---
title: Models
url: https://platform.claude.com/docs/en/api/beta/models
---

# Models

## List Models

**GET** `/v1/models`

List available models.

Use the response to determine which models are available through the API. More recently released models are listed first.

### Query parameters

- `after_id: optional string`

  ID of the object to use as a cursor for pagination. When provided, returns the page of results immediately after this object.

- `before_id: optional string`

  ID of the object to use as a cursor for pagination. When provided, returns the page of results immediately before this object.

- `"lifecycle[]": optional array of "active" or "deprecated" or "retired"`

  Filter the list to models in any of the given lifecycle stages (`active`, `deprecated`, or `retired`). Accepts up to 3 values. When omitted, the list contains the `active` and `deprecated` models; `retired` models appear only when `retired` is requested explicitly.

  maxItems: 3

  - `"active"`

  - `"deprecated"`

  - `"retired"`

- `limit: optional number`

  Number of items to return per page.

  Defaults to `20`. Ranges from `1` to `1000`.

  default: 20, minimum: 1, maximum: 1000
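
The following minimal sketch validates these parameters against the documented limits and encodes them as a query string. The `build_list_query` helper is hypothetical, and sending the array as one `lifecycle[]` pair per value is an assumption based on the parameter name.

```python
from urllib.parse import urlencode

LIFECYCLE_STAGES = {"active", "deprecated", "retired"}


def build_list_query(lifecycle=(), limit=20, after_id=None, before_id=None):
    """Hypothetical helper: encode the List Models query parameters."""
    if not 1 <= limit <= 1000:
        raise ValueError("limit must be between 1 and 1000")
    if len(lifecycle) > 3 or not set(lifecycle) <= LIFECYCLE_STAGES:
        raise ValueError("lifecycle accepts up to 3 known stages")

    # Assumption: the array is sent as one `lifecycle[]` pair per value.
    params = [("lifecycle[]", stage) for stage in lifecycle]
    params.append(("limit", limit))

    # Include cursors only when the caller supplies them.
    if after_id is not None:
        params.append(("after_id", after_id))
    if before_id is not None:
        params.append(("before_id", before_id))
    return urlencode(params)


print(build_list_query(lifecycle=["active", "retired"], limit=50))
# lifecycle%5B%5D=active&lifecycle%5B%5D=retired&limit=50
```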

### Headers

- `"anthropic-version": optional string`

  The version of the Claude API you want to use.

  For details, see [versioning and version history](https://platform.claude.com/docs/en/api/versioning?sdk=http).

- `"anthropic-beta": optional array of AnthropicBeta`

  Optional header that specifies one or more beta versions to use.

  - `string`

  - `"computer-use-2024-10-22"`

  - `"computer-use-2025-01-24"`

  - `"output-128k-2025-02-19"`

  - `"mcp-client-2025-04-04"`

  - `"mcp-client-2025-11-20"`

  - `"dev-full-thinking-2025-05-14"`

  - `"interleaved-thinking-2025-05-14"`

  - `"code-execution-2025-05-22"`

  - `"context-1m-2025-08-07"`

  - `"context-management-2025-06-27"`

  - `"model-context-window-exceeded-2025-08-26"`

  - `"fast-mode-2026-02-01"`

  - `"output-300k-2026-03-24"`

  - `"user-profiles-2026-03-24"`

  - `"user-profiles-2026-08-18"`

  - `"user-profiles-2026-09-04"`

  - `"advisor-tool-2026-03-01"`

  - `"managed-agents-2026-04-01"`

  - `"dreaming-2026-04-21"`

  - `"thinking-token-count-2026-05-13"`

  - `"server-side-fallback-2026-06-01"`

  - `"server-side-fallback-2026-07-01"`

  - `"fallback-credit-2026-06-01"`

  - `"fallback-credit-2026-07-01"`

  - `"agent-memory-2026-07-22"`

  - `"mid-conversation-tool-changes-2026-07-01"`

  - `"compact-2026-01-12"`

  - `"computer-use-2025-11-24"`

  - `"mcp-tunnels-2026-06-22"`

  - `"structured-outputs-2025-11-13"`

  - `"task-budgets-2026-03-13"`

  - `"thinking-display-updates-2026-08-18"`

  - `"mid-conversation-output-config-2026-07-01"`

  - `"thinking-binding-controls-2026-08-01"`

  - `"mid-conversation-system-clear-at-2026-08-21"`

  - `"compact-2026-09-04"`

  - `"inline-tools-2026-09-15"`

  - `"mcp-client-2026-09-15"`

  - `"ce-plugins-2026-09-01"`

  - `"spend-limit-reads-2026-09-26"`

  - `"telemetry-destinations-2026-08-11"`

  - `"webhooks-2026-10-07"`

  - `"admin-user-sign-out-2026-10-08"`

  - `"message-threads-2026-08-12"`

  - `"analytics-usage-cost-2026-08-24"`

  - `"experimental-claude-tag-2026-10-21"`

  - `"admin-ip-allowlist-2026-10-22"`

  - `"ce-claude-code-managed-settings-2026-10-06"`

  - `"ce-connectors-2026-09-16"`

  - `"ce-project-tags-2026-10-09"`

  - `"efs-2026-10-01"`

  - `"google-managed-data-controls-2026-09-01"`

  - `"mcp-client-2026-11-21"`

  - `"platform-efs-attestation-2026-11-05"`

  - `"resumption-2026-10-08"`

  - `"thinking-display-titles-2026-12-01"`

  - `"user-profiles-billing-2026-10-01"`

- `"anthropic-workspace-id": optional string`

  Optional header to select the Workspace for this request. The value is a Workspace ID (for example, `wrkspc_011CZkZaBF1tNoB5wlCeusgy`).

  Only needed for credentials that can act on more than one Workspace. A credential that belongs to a specific Workspace may omit it; if sent, it must match that Workspace.
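
As a rough sketch, a client might assemble these headers as follows, sending the optional ones only when they have a value. The `build_headers` helper and the key value are hypothetical, the `Authorization` header mirrors the curl examples on this page, and joining several beta names with commas is an assumption about how the array is serialized.

```python
def build_headers(api_key, version, betas=(), workspace_id=None):
    """Hypothetical helper: build request headers for the Models API."""
    headers = {
        "Authorization": f"Bearer {api_key}",
        "anthropic-version": version,
    }
    if betas:
        # Assumption: multiple beta names share one comma-separated header.
        headers["anthropic-beta"] = ",".join(betas)
    if workspace_id is not None:
        # Needed only for credentials that can act on several Workspaces.
        headers["anthropic-workspace-id"] = workspace_id
    return headers


headers = build_headers(
    api_key="placeholder-key",  # hypothetical value
    version="2026-10-21",
    betas=["compact-2026-09-04", "fast-mode-2026-02-01"],
)
print(headers["anthropic-beta"])
# compact-2026-09-04,fast-mode-2026-02-01
```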

### Returns

- `data: array of BetaModelInfo`

  - `type: "model"`

    Object type.

    For Models, this is always `"model"`.

    default: model

  - `id: string`

    Unique model identifier.

  - `allowed_fallback_models: array of string or null`

    Model IDs this model accepts as `fallbacks[i].model` on the Messages API. An empty list means the `fallbacks` parameter is not supported when this model is the primary model.

  - `capabilities: BetaModelCapabilities or null`

    Object mapping capability names to their support details. Keys are always present for all known capabilities.

    - `async_tools: BetaCapabilitySupport`

      Whether the model accepts async tools: the `wait_20261101` tool, a `tool_result` whose `status` is `running`, and later results for the same tool call. When `supported` is false, a request that uses any of them gets a 400 from this model.

      - `supported: boolean`

        Whether this capability is supported by the model.

    - `batch: BetaCapabilitySupport`

      Whether the model supports the Batch API.

    - `citations: BetaCapabilitySupport`

      Whether the model supports citation generation.

    - `code_execution: BetaCapabilitySupport`

      Whether code that the model runs in the code execution tool can call the request's other tools, as in programmatic tool calling and dynamic filtering for web search and web fetch. Support for the code execution tool itself is in `server_tools.code_execution`.

    - `compaction: BetaCompactionCapability or null`

      Server-side compaction support (the top-level `compaction` parameter) and the accepted `compaction.type` values.

      - `summarize: BetaCapabilitySupport`

        Whether the `summarize` compaction type is supported.

      - `supported: boolean`

        Whether this capability is supported by the model.

    - `context_management: BetaContextManagementCapability`

      Context management support and available strategies.

      - `clear_thinking_20251015: BetaCapabilitySupport or null`

        Whether the `clear_thinking_20251015` strategy is supported.

      - `clear_tool_uses_20250919: BetaCapabilitySupport or null`

        Whether the `clear_tool_uses_20250919` strategy is supported.

      - `compact_20260112: BetaCapabilitySupport or null`

        Whether the `compact_20260112` strategy is supported.

      - `supported: boolean`

        Whether this capability is supported by the model.

    - `effort: BetaEffortCapability`

      Effort (`reasoning_effort`) support and available levels.

      - `high: BetaCapabilitySupport`

        Whether the model supports the `high` effort level.

      - `low: BetaCapabilitySupport`

        Whether the model supports the `low` effort level.

      - `max: BetaCapabilitySupport`

        Whether the model supports the `max` effort level.

      - `medium: BetaCapabilitySupport`

        Whether the model supports the `medium` effort level.

      - `supported: boolean`

        Whether this capability is supported by the model.

      - `xhigh: BetaCapabilitySupport or null`

        Whether the model supports the `xhigh` effort level.

    - `image_input: BetaCapabilitySupport`

      Whether the model accepts image content blocks.

    - `pdf_input: BetaCapabilitySupport`

      Whether the model accepts PDF content blocks.

    - `server_tools: BetaServerToolsCapability`

      Whether this model supports the web search and code execution server tools. `supported` is true when the model supports at least one of the tools. A supported tool can still be rejected for your organization, for example when an admin has turned web search off.

      - `code_execution: BetaCapabilitySupport`

        Whether the model supports the code execution tool: true when the model supports at least one version of the tool, not necessarily every version.

      - `supported: boolean`

        Whether this capability is supported by the model.

      - `web_search: BetaCapabilitySupport`

        Whether the model supports the web search tool: true when the model supports at least one version of the tool, not necessarily every version.

    - `structured_outputs: BetaCapabilitySupport`

      Whether the model supports structured outputs, JSON mode, and strict tool schemas.

    - `thinking: BetaThinkingCapability`

      Thinking capability and supported type configurations.

      - `supported: boolean`

        Whether this capability is supported by the model.

      - `types: BetaThinkingTypes`

        Supported thinking type configurations.

        - `adaptive: BetaCapabilitySupport`

          Whether the model accepts thinking with type `adaptive` (the model decides whether and how much to think).

        - `between_tools: BetaCapabilitySupport`

          Whether the model accepts thinking with type `between_tools` (thinking is turned off, and any short progress updates the model writes between tool calls come back as thinking blocks). `supported` is false exactly when this model returns a 400 for the type itself. A request that sends `between_tools` can still be rejected for another reason, such as an effort level the model does not allow with thinking off.

        - `disabled: BetaCapabilitySupport`

          Whether the model accepts thinking with type `disabled` (thinking is turned off). `supported` is false exactly when this model returns a 400 for the type itself, and it is true on a model that does not support thinking. A request that sends `disabled` can still be rejected for another reason, such as an effort level the model does not allow with thinking off.

        - `enabled: BetaCapabilitySupport`

          Whether the model accepts thinking with type `enabled` (extended thinking with a caller-set `budget_tokens`).

  - `created_at: string`

    RFC 3339 datetime string for when the model was released. May be set to an epoch value if the release date is unknown.

    format: date-time

  - `deprecated_at: string or null`

    RFC 3339 datetime string representing the time of the model's most recent deprecation. Populated for `deprecated` and `retired` models; `null` while the model is `active`.

    format: date-time

  - `display_name: string`

    A human-readable name for the model.

  - `lifecycle: "active" or "deprecated" or "retired"`

    The model's current lifecycle stage.

    - `active`: The model is available for use, open to new adopters, and not scheduled for retirement.
    - `deprecated`: The model remains callable for organizations with existing access, but is headed for retirement and closed to new adopters.
    - `retired`: The model is no longer available for use; inference requests naming it fail. It remains in the catalogue as the historical record of its retirement.

    default: active

    - `"active"`

    - `"deprecated"`

    - `"retired"`

  - `line: BetaModelLine or null`

    The model line this model belongs to, such as `opus` for both Claude Opus 4.5 and Claude Opus 4.6. More lines may be added. `null` when the model belongs to no line; do not infer a line from the `id`.

    - `"haiku"`

    - `"sonnet"`

    - `"opus"`

    - `"fable"`

    - `"mythos"`

  - `max_input_tokens: number or null`

    Maximum input context window size in tokens for this model.

  - `max_tokens: number or null`

    Maximum value for the `max_tokens` parameter when using this model.

  - `retires_at: string or null`

    RFC 3339 datetime string representing the model's currently scheduled retirement date. The schedule can be revised until retirement occurs; `null` while the model is `active` or while no retirement is scheduled. A past date on a `deprecated` model means retirement is overdue, not that it has occurred: `lifecycle` is the retirement signal.

    format: date-time

- `first_id: string or null`

  First ID in the `data` list. Can be used as the `before_id` for the previous page.

- `has_more: boolean`

  Whether more results exist in the requested page direction.

- `last_id: string or null`

  Last ID in the `data` list. Can be used as the `after_id` for the next page.
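
A minimal sketch of forward pagination with `has_more` and `last_id` might look like this. The `iter_models` and `fetch_page` names are hypothetical, and the in-memory pages with made-up model IDs stand in for real `GET /v1/models` calls.

```python
def iter_models(fetch_page):
    """Hypothetical helper: yield every model across all pages."""
    after_id = None  # no cursor on the first request
    while True:
        page = fetch_page(after_id)
        yield from page["data"]
        # Stop when no results remain or there is no cursor to follow.
        if not page["has_more"] or page["last_id"] is None:
            return
        after_id = page["last_id"]


# Hypothetical pages keyed by the `after_id` cursor that requests them.
PAGES = {
    None: {
        "data": [{"id": "model-c"}, {"id": "model-b"}],
        "has_more": True,
        "last_id": "model-b",
    },
    "model-b": {
        "data": [{"id": "model-a"}],
        "has_more": False,
        "last_id": "model-a",
    },
}

ids = [model["id"] for model in iter_models(PAGES.__getitem__)]
print(ids)
# ['model-c', 'model-b', 'model-a']
```

Paging backward follows the same pattern, passing `first_id` as `before_id`.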

### Errors

In addition to the general [HTTP errors](https://platform.claude.com/docs/en/api/errors?sdk=http) that any method can return, this method can return the codes below.

Each code is the value of `error.details.error_code` in the response body.

- `claude_code_key_creator_not_member` (HTTP status 400)

  The API key belongs to the Claude Code workspace, and the user who created it is no longer a member of the organization or of that workspace.

- `organization_on_hold` (HTTP status 400)

  Anthropic has disabled the organization for trust and safety reasons. An organization disabled for any other reason, such as billing, does not get this code. `appeal_url`, when present, is where the organization can appeal.
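
Both codes share HTTP status 400, so a client has to read `error.details.error_code` to tell them apart. The sketch below does that; `describe_error`, its messages, and the sample body are hypothetical.

```python
def describe_error(body):
    """Hypothetical helper: map an error response body to a short message."""
    details = body.get("error", {}).get("details") or {}
    code = details.get("error_code")

    if code == "claude_code_key_creator_not_member":
        return "API key creator is no longer a member"
    if code == "organization_on_hold":
        return "Organization on hold"
    # Any other body falls back to general HTTP error handling.
    return "General HTTP error"


sample = {
    "error": {
        "details": {
            "error_code": "organization_on_hold",
        }
    }
}
print(describe_error(sample))
# Organization on hold
```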

### Example

```bash
curl https://api.anthropic.com/v1/models \
    -H 'anthropic-version: 2026-10-21' \
    -H "Authorization: Bearer $ANTHROPIC_API_KEY"
```

#### Response (200)

```json
{
  "data": [
    {
      "id": "claude-opus-5-5",
      "allowed_fallback_models": [
        "string"
      ],
      "capabilities": {
        "async_tools": {
          "supported": true
        },
        "batch": {
          "supported": true
        },
        "citations": {
          "supported": true
        },
        "code_execution": {
          "supported": true
        },
        "compaction": {
          "summarize": {
            "supported": true
          },
          "supported": true
        },
        "context_management": {
          "clear_thinking_20251015": {
            "supported": true
          },
          "clear_tool_uses_20250919": {
            "supported": true
          },
          "compact_20260112": {
            "supported": true
          },
          "supported": true
        },
        "effort": {
          "high": {
            "supported": true
          },
          "low": {
            "supported": true
          },
          "max": {
            "supported": true
          },
          "medium": {
            "supported": true
          },
          "supported": true,
          "xhigh": {
            "supported": true
          }
        },
        "image_input": {
          "supported": true
        },
        "pdf_input": {
          "supported": true
        },
        "server_tools": {
          "code_execution": {
            "supported": true
          },
          "supported": true,
          "web_search": {
            "supported": true
          }
        },
        "structured_outputs": {
          "supported": true
        },
        "thinking": {
          "supported": true,
          "types": {
            "adaptive": {
              "supported": true
            },
            "between_tools": {
              "supported": true
            },
            "disabled": {
              "supported": true
            },
            "enabled": {
              "supported": true
            }
          }
        }
      },
      "created_at": "2026-09-21T00:00:00Z",
      "deprecated_at": "2019-12-27T18:11:19.117Z",
      "display_name": "Claude Opus 5.5",
      "lifecycle": "active",
      "line": "opus",
      "max_input_tokens": 0,
      "max_tokens": 0,
      "retires_at": "2019-12-27T18:11:19.117Z",
      "type": "model"
    }
  ],
  "first_id": "first_id",
  "has_more": true,
  "last_id": "last_id"
}
```
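
Because more recently released models come first, the first entry in `data` that meets a requirement is also the newest match. This sketch picks the newest `active` model in a given line that supports web search. The helper name and the trimmed model records are hypothetical, and treating `null` capabilities as unsupported is an assumption.

```python
def newest_with_web_search(models, line):
    """Hypothetical helper: return the first matching model ID, or None."""
    for model in models:  # the API lists newer models first
        if model["lifecycle"] != "active" or model["line"] != line:
            continue
        capabilities = model["capabilities"]
        # Assumption: null capabilities are treated as "not supported".
        if capabilities is None:
            continue
        if capabilities["server_tools"]["web_search"]["supported"]:
            return model["id"]
    return None


def record(model_id, line, web_search):
    """Build a hypothetical model record trimmed to the fields used above."""
    return {
        "id": model_id,
        "lifecycle": "active",
        "line": line,
        "capabilities": {
            "server_tools": {"web_search": {"supported": web_search}}
        },
    }


models = [
    record("model-c", "sonnet", True),
    record("model-b", "opus", False),
    record("model-a", "opus", True),
]
print(newest_with_web_search(models, "opus"))
# model-a
```

The filter reads the `line` field rather than parsing `id`, since a line should not be inferred from the ID.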

### Example (Claude Platform on AWS)

```bash
curl "https://aws-external-anthropic.$AWS_REGION.api.aws/v1/models" \
    -H 'anthropic-version: 2026-10-21' \
    --aws-sigv4 "aws:amz:$AWS_REGION:aws-external-anthropic" \
    --user "$AWS_ACCESS_KEY_ID:$AWS_SECRET_ACCESS_KEY" \
    -H "x-amz-security-token: $AWS_SESSION_TOKEN" \
    -H "anthropic-workspace-id: $ANTHROPIC_AWS_WORKSPACE_ID"
```

### Example (Google Cloud, Anthropic managed)

```bash
curl "https://claude.googleapis.com/v1/projects/$ANTHROPIC_GOOGLE_CLOUD_PROJECT/locations/global/workspaces/$ANTHROPIC_GOOGLE_CLOUD_WORKSPACE_ID/invoke/v1/models" \
    -H 'anthropic-version: 2026-10-21' \
    -H "Authorization: Bearer $(gcloud auth application-default print-access-token)"
```

## Get a Model

**GET** `/v1/models/{model_id}`

Get a specific model.

Use the response to look up information about a specific model or to resolve a model alias to a model ID.

### Path parameters

- `model_id: string`

  Model identifier or alias.
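
A minimal sketch of alias resolution requests the alias as `model_id` and reads `id` from the returned object. The helper names, the alias `example-alias`, and the stubbed response are hypothetical; `get_json` stands in for an authenticated HTTP GET.

```python
from urllib.parse import quote

BASE_URL = "https://api.anthropic.com/v1/models"


def model_url(model_id):
    """Hypothetical helper: build the Get a Model URL."""
    # Percent-encode the value so it stays a single path segment.
    return f"{BASE_URL}/{quote(model_id, safe='')}"


def resolve_model_id(name, get_json):
    """Hypothetical helper: return the model ID for an ID or alias."""
    return get_json(model_url(name))["id"]


# Hypothetical stub that replaces the network call.
RESPONSES = {model_url("example-alias"): {"id": "example-model-id"}}

print(resolve_model_id("example-alias", RESPONSES.__getitem__))
# example-model-id
```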

### Headers

- `"anthropic-version": optional string`

  The version of the Claude API you want to use.

  For details, see [versioning and version history](https://platform.claude.com/docs/en/api/versioning?sdk=http).

- `"anthropic-beta": optional array of AnthropicBeta`

  Optional header that specifies one or more beta versions to use.

  - `string`

  - `"computer-use-2024-10-22"`

  - `"computer-use-2025-01-24"`

  - `"output-128k-2025-02-19"`

  - `"mcp-client-2025-04-04"`

  - `"mcp-client-2025-11-20"`

  - `"dev-full-thinking-2025-05-14"`

  - `"interleaved-thinking-2025-05-14"`

  - `"code-execution-2025-05-22"`

  - `"context-1m-2025-08-07"`

  - `"context-management-2025-06-27"`

  - `"model-context-window-exceeded-2025-08-26"`

  - `"fast-mode-2026-02-01"`

  - `"output-300k-2026-03-24"`

  - `"user-profiles-2026-03-24"`

  - `"user-profiles-2026-08-18"`

  - `"user-profiles-2026-09-04"`

  - `"advisor-tool-2026-03-01"`

  - `"managed-agents-2026-04-01"`

  - `"dreaming-2026-04-21"`

  - `"thinking-token-count-2026-05-13"`

  - `"server-side-fallback-2026-06-01"`

  - `"server-side-fallback-2026-07-01"`

  - `"fallback-credit-2026-06-01"`

  - `"fallback-credit-2026-07-01"`

  - `"agent-memory-2026-07-22"`

  - `"mid-conversation-tool-changes-2026-07-01"`

  - `"compact-2026-01-12"`

  - `"computer-use-2025-11-24"`

  - `"mcp-tunnels-2026-06-22"`

  - `"structured-outputs-2025-11-13"`

  - `"task-budgets-2026-03-13"`

  - `"thinking-display-updates-2026-08-18"`

  - `"mid-conversation-output-config-2026-07-01"`

  - `"thinking-binding-controls-2026-08-01"`

  - `"mid-conversation-system-clear-at-2026-08-21"`

  - `"compact-2026-09-04"`

  - `"inline-tools-2026-09-15"`

  - `"mcp-client-2026-09-15"`

  - `"ce-plugins-2026-09-01"`

  - `"spend-limit-reads-2026-09-26"`

  - `"telemetry-destinations-2026-08-11"`

  - `"webhooks-2026-10-07"`

  - `"admin-user-sign-out-2026-10-08"`

  - `"message-threads-2026-08-12"`

  - `"analytics-usage-cost-2026-08-24"`

  - `"experimental-claude-tag-2026-10-21"`

  - `"admin-ip-allowlist-2026-10-22"`

  - `"ce-claude-code-managed-settings-2026-10-06"`

  - `"ce-connectors-2026-09-16"`

  - `"ce-project-tags-2026-10-09"`

  - `"efs-2026-10-01"`

  - `"google-managed-data-controls-2026-09-01"`

  - `"mcp-client-2026-11-21"`

  - `"platform-efs-attestation-2026-11-05"`

  - `"resumption-2026-10-08"`

  - `"thinking-display-titles-2026-12-01"`

  - `"user-profiles-billing-2026-10-01"`

- `"anthropic-workspace-id": optional string`

  Optional header to select the Workspace for this request. The value is a Workspace ID (for example, `wrkspc_011CZkZaBF1tNoB5wlCeusgy`).

  Only needed for credentials that can act on more than one Workspace. A credential that belongs to a specific Workspace may omit it; if sent, it must match that Workspace.

### Returns

- `BetaModelInfo object`

  - `type: "model"`

    Object type.

    For Models, this is always `"model"`.

    default: model

  - `id: string`

    Unique model identifier.

  - `allowed_fallback_models: array of string or null`

    Model IDs this model accepts as `fallbacks[i].model` on the Messages API. An empty list means the `fallbacks` parameter is not supported when this model is the primary model.

  - `capabilities: BetaModelCapabilities or null`

    Object mapping capability names to their support details. Keys are always present for all known capabilities.

    - `async_tools: BetaCapabilitySupport`

      Whether the model accepts async tools: the `wait_20261101` tool, a `tool_result` whose `status` is `running`, and later results for the same tool call. When `supported` is false, a request that uses any of them gets a 400 from this model.

      - `supported: boolean`

        Whether this capability is supported by the model.

    - `batch: BetaCapabilitySupport`

      Whether the model supports the Batch API.

    - `citations: BetaCapabilitySupport`

      Whether the model supports citation generation.

    - `code_execution: BetaCapabilitySupport`

      Whether code that the model runs in the code execution tool can call the request's other tools, as in programmatic tool calling and dynamic filtering for web search and web fetch. Support for the code execution tool itself is in `server_tools.code_execution`.

    - `compaction: BetaCompactionCapability or null`

      Server-side compaction support (the top-level `compaction` parameter) and the accepted `compaction.type` values.

      - `summarize: BetaCapabilitySupport`

        Whether the `summarize` compaction type is supported.

      - `supported: boolean`

        Whether this capability is supported by the model.

    - `context_management: BetaContextManagementCapability`

      Context management support and available strategies.

      - `clear_thinking_20251015: BetaCapabilitySupport or null`

        Whether the `clear_thinking_20251015` strategy is supported.

      - `clear_tool_uses_20250919: BetaCapabilitySupport or null`

        Whether the `clear_tool_uses_20250919` strategy is supported.

      - `compact_20260112: BetaCapabilitySupport or null`

        Whether the `compact_20260112` strategy is supported.

      - `supported: boolean`

        Whether this capability is supported by the model.

    - `effort: BetaEffortCapability`

      Effort (`reasoning_effort`) support and available levels.

      - `high: BetaCapabilitySupport`

        Whether the model supports the `high` effort level.

      - `low: BetaCapabilitySupport`

        Whether the model supports the `low` effort level.

      - `max: BetaCapabilitySupport`

        Whether the model supports the `max` effort level.

      - `medium: BetaCapabilitySupport`

        Whether the model supports the `medium` effort level.

      - `supported: boolean`

        Whether this capability is supported by the model.

      - `xhigh: BetaCapabilitySupport or null`

        Whether the model supports the `xhigh` effort level.

    - `image_input: BetaCapabilitySupport`

      Whether the model accepts image content blocks.

    - `pdf_input: BetaCapabilitySupport`

      Whether the model accepts PDF content blocks.

    - `server_tools: BetaServerToolsCapability`

      Whether this model supports the web search and code execution server tools. `supported` is true when the model supports at least one of the tools. A supported tool can still be rejected for your organization, for example when an admin has turned web search off.

      - `code_execution: BetaCapabilitySupport`

        Whether the model supports the code execution tool: true when the model supports at least one version of the tool, not necessarily every version.

      - `supported: boolean`

        Whether this capability is supported by the model.

      - `web_search: BetaCapabilitySupport`

        Whether the model supports the web search tool: true when the model supports at least one version of the tool, not necessarily every version.

    - `structured_outputs: BetaCapabilitySupport`

      Whether the model supports structured outputs, JSON mode, and strict tool schemas.

    - `thinking: BetaThinkingCapability`

      Thinking capability and supported type configurations.

      - `supported: boolean`

        Whether this capability is supported by the model.

      - `types: BetaThinkingTypes`

        Supported thinking type configurations.

        - `adaptive: BetaCapabilitySupport`

          Whether the model accepts thinking with type `adaptive` (the model decides whether and how much to think).

        - `between_tools: BetaCapabilitySupport`

          Whether the model accepts thinking with type `between_tools` (thinking is turned off, and any short progress updates the model writes between tool calls come back as thinking blocks). `supported` is false exactly when this model returns a 400 for the type itself. A request that sends `between_tools` can still be rejected for another reason, such as an effort level the model does not allow with thinking off.

        - `disabled: BetaCapabilitySupport`

          Whether the model accepts thinking with type `disabled` (thinking is turned off). `supported` is false exactly when this model returns a 400 for the type itself, and it is true on a model that does not support thinking. A request that sends `disabled` can still be rejected for another reason, such as an effort level the model does not allow with thinking off.

        - `enabled: BetaCapabilitySupport`

          Whether the model accepts thinking with type `enabled` (extended thinking with a caller-set `budget_tokens`).

  - `created_at: string`

    RFC 3339 datetime string for when the model was released. May be set to an epoch value if the release date is unknown.

    format: date-time

  - `deprecated_at: string or null`

    RFC 3339 datetime string representing the time of the model's most recent deprecation. Populated for `deprecated` and `retired` models; `null` while the model is `active`.

    format: date-time

  - `display_name: string`

    A human-readable name for the model.

  - `lifecycle: "active" or "deprecated" or "retired"`

    The model's current lifecycle stage.

    - `active`: The model is available for use, open to new adopters, and not scheduled for retirement.
    - `deprecated`: The model remains callable for organizations with existing access, but is headed for retirement and closed to new adopters.
    - `retired`: The model is no longer available for use; inference requests naming it fail. It remains in the catalogue as the historical record of its retirement.

    default: active

    - `"active"`

    - `"deprecated"`

    - `"retired"`

  - `line: BetaModelLine or null`

    The model line this model belongs to, such as `opus` for both Claude Opus 4.5 and Claude Opus 4.6. More lines may be added. `null` when the model belongs to no line; do not infer a line from the `id`.

    - `"haiku"`

    - `"sonnet"`

    - `"opus"`

    - `"fable"`

    - `"mythos"`

  - `max_input_tokens: number or null`

    Maximum input context window size in tokens for this model.

  - `max_tokens: number or null`

    Maximum value for the `max_tokens` parameter when using this model.

  - `retires_at: string or null`

    RFC 3339 datetime string representing the model's currently scheduled retirement date. The schedule can be revised until retirement occurs; `null` while the model is `active` or while no retirement is scheduled. A past date on a `deprecated` model means retirement is overdue, not that it has occurred: `lifecycle` is the retirement signal.

    format: date-time
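
The rule that `lifecycle`, not `retires_at`, signals retirement can be sketched as follows. The `retirement_status` helper, its labels, and the sample dates are hypothetical.

```python
from datetime import datetime, timezone


def parse_rfc3339(value):
    # Replace "Z" so the string also parses on Python versions before 3.11.
    return datetime.fromisoformat(value.replace("Z", "+00:00"))


def retirement_status(model, now):
    """Hypothetical helper: summarize where a model stands on retirement."""
    # `lifecycle` is the retirement signal, so check it before any date.
    if model["lifecycle"] != "deprecated":
        return model["lifecycle"]
    if model["retires_at"] is None:
        return "deprecated, no retirement scheduled"
    if parse_rfc3339(model["retires_at"]) <= now:
        # A past date on a deprecated model means overdue, not retired.
        return "deprecated, retirement overdue"
    return "deprecated, retirement scheduled"


now = datetime(2026, 11, 1, tzinfo=timezone.utc)  # hypothetical current time
model = {"lifecycle": "deprecated", "retires_at": "2026-10-01T00:00:00Z"}
print(retirement_status(model, now))
# deprecated, retirement overdue
```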

### Errors

In addition to the general [HTTP errors](https://platform.claude.com/docs/en/api/errors?sdk=http) that any method can return, this method can return the codes below.

Each code is the value of `error.details.error_code` in the response body.

- `claude_code_key_creator_not_member` (HTTP status 400)

  The API key belongs to the Claude Code workspace, and the user who created it is no longer a member of the organization or of that workspace.

- `organization_on_hold` (HTTP status 400)

  Anthropic has disabled the organization for trust and safety reasons. An organization disabled for any other reason, such as billing, does not get this code. `appeal_url`, when present, is where the organization can appeal.

### Example

```bash
curl "https://api.anthropic.com/v1/models/$MODEL_ID" \
    -H 'anthropic-version: 2026-10-21' \
    -H "Authorization: Bearer $ANTHROPIC_API_KEY"
```

#### Response (200)

```json
{
  "id": "claude-opus-5-5",
  "allowed_fallback_models": [
    "string"
  ],
  "capabilities": {
    "async_tools": {
      "supported": true
    },
    "batch": {
      "supported": true
    },
    "citations": {
      "supported": true
    },
    "code_execution": {
      "supported": true
    },
    "compaction": {
      "summarize": {
        "supported": true
      },
      "supported": true
    },
    "context_management": {
      "clear_thinking_20251015": {
        "supported": true
      },
      "clear_tool_uses_20250919": {
        "supported": true
      },
      "compact_20260112": {
        "supported": true
      },
      "supported": true
    },
    "effort": {
      "high": {
        "supported": true
      },
      "low": {
        "supported": true
      },
      "max": {
        "supported": true
      },
      "medium": {
        "supported": true
      },
      "supported": true,
      "xhigh": {
        "supported": true
      }
    },
    "image_input": {
      "supported": true
    },
    "pdf_input": {
      "supported": true
    },
    "server_tools": {
      "code_execution": {
        "supported": true
      },
      "supported": true,
      "web_search": {
        "supported": true
      }
    },
    "structured_outputs": {
      "supported": true
    },
    "thinking": {
      "supported": true,
      "types": {
        "adaptive": {
          "supported": true
        },
        "between_tools": {
          "supported": true
        },
        "disabled": {
          "supported": true
        },
        "enabled": {
          "supported": true
        }
      }
    }
  },
  "created_at": "2026-09-21T00:00:00Z",
  "deprecated_at": "2019-12-27T18:11:19.117Z",
  "display_name": "Claude Opus 5.5",
  "lifecycle": "active",
  "line": "opus",
  "max_input_tokens": 0,
  "max_tokens": 0,
  "retires_at": "2019-12-27T18:11:19.117Z",
  "type": "model"
}
```
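
One possible use of this object is to check a Messages API request locally before sending it. The sketch below compares `max_tokens`, `fallbacks`, and the thinking type against the model record. The `preflight` helper and the sample values are hypothetical, and the helper skips a check when its field is `null`; passing these checks does not guarantee that the API accepts the request.

```python
def preflight(model, request):
    """Hypothetical helper: list request settings the model would not accept."""
    problems = []

    # Skip a check when its field is null.
    limit = model["max_tokens"]
    if limit is not None and request["max_tokens"] > limit:
        problems.append(f"max_tokens exceeds {limit}")

    allowed = model["allowed_fallback_models"]
    if allowed is not None:
        for fallback in request.get("fallbacks", []):
            if fallback["model"] not in allowed:
                problems.append(f"fallback not allowed: {fallback['model']}")

    capabilities = model["capabilities"]
    thinking = request.get("thinking")
    if capabilities is not None and thinking is not None:
        entry = capabilities["thinking"]["types"].get(thinking["type"])
        if entry is None or not entry["supported"]:
            problems.append(f"thinking type not supported: {thinking['type']}")

    return problems


# Hypothetical model record trimmed to the fields used above.
model = {
    "max_tokens": 1000,
    "allowed_fallback_models": ["model-a"],
    "capabilities": {"thinking": {"types": {"adaptive": {"supported": True}}}},
}
request = {
    "max_tokens": 2000,
    "fallbacks": [{"model": "model-b"}],
    "thinking": {"type": "adaptive"},
}
print(preflight(model, request))
# ['max_tokens exceeds 1000', 'fallback not allowed: model-b']
```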

### Example (Claude Platform on AWS)

```bash
curl "https://aws-external-anthropic.$AWS_REGION.api.aws/v1/models/$MODEL_ID" \
    -H 'anthropic-version: 2026-10-21' \
    --aws-sigv4 "aws:amz:$AWS_REGION:aws-external-anthropic" \
    --user "$AWS_ACCESS_KEY_ID:$AWS_SECRET_ACCESS_KEY" \
    -H "x-amz-security-token: $AWS_SESSION_TOKEN" \
    -H "anthropic-workspace-id: $ANTHROPIC_AWS_WORKSPACE_ID"
```

### Example (Google Cloud, Anthropic managed)

```bash
curl "https://claude.googleapis.com/v1/projects/$ANTHROPIC_GOOGLE_CLOUD_PROJECT/locations/global/workspaces/$ANTHROPIC_GOOGLE_CLOUD_WORKSPACE_ID/invoke/v1/models/$MODEL_ID" \
    -H 'anthropic-version: 2026-10-21' \
    -H "Authorization: Bearer $(gcloud auth application-default print-access-token)"
```

## Domain types

### Beta Capability Support

- `BetaCapabilitySupport object`

  Indicates whether a capability is supported.

  - `supported: boolean`

    Whether this capability is supported by the model.
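
Since every capability reports a `supported` flag, a short recursive walk can flatten a `capabilities` object into dotted names. This is a sketch; the helper name and the trimmed sample object are hypothetical.

```python
def supported_capabilities(node, prefix=""):
    """Hypothetical helper: list dotted paths whose `supported` flag is true."""
    names = []
    for key, value in node.items():
        # Skip the boolean `supported` flag itself and any null entries.
        if not isinstance(value, dict):
            continue
        path = f"{prefix}{key}"
        if value.get("supported"):
            names.append(path)
        # Descend into nested objects such as `thinking.types`.
        names.extend(supported_capabilities(value, prefix=f"{path}."))
    return names


capabilities = {
    "batch": {"supported": True},
    "compaction": None,
    "thinking": {
        "supported": True,
        "types": {
            "adaptive": {"supported": True},
            "enabled": {"supported": False},
        },
    },
}
print(supported_capabilities(capabilities))
# ['batch', 'thinking', 'thinking.types.adaptive']
```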

### Beta Compaction Capability

- `BetaCompactionCapability object`

  Compaction capability details: whether the model accepts the top-level `compaction` request parameter, with one entry per supported `compaction.type` value.

  - `summarize: BetaCapabilitySupport`

    Whether the `summarize` compaction type is supported.

    - `supported: boolean`

      Whether this capability is supported by the model.

  - `supported: boolean`

    Whether this capability is supported by the model.
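
A client might add the `compaction` parameter only when both the capability and the requested type are supported, as in this sketch. The `compaction_params` helper is hypothetical.

```python
def compaction_params(compaction, type_name="summarize"):
    """Hypothetical helper: return extra request fields, or an empty dict."""
    # The capability may be null, or present with `supported` set to false.
    if compaction is None or not compaction["supported"]:
        return {}
    entry = compaction.get(type_name)
    if entry is None or not entry["supported"]:
        return {}
    return {"compaction": {"type": type_name}}


capability = {"supported": True, "summarize": {"supported": True}}
print(compaction_params(capability))
# {'compaction': {'type': 'summarize'}}
```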

### Beta Context Management Capability

- `BetaContextManagementCapability object`

  Context management capability details.

  - `clear_thinking_20251015: BetaCapabilitySupport or null`

    Whether the `clear_thinking_20251015` strategy is supported.

    - `supported: boolean`

      Whether this capability is supported by the model.

  - `clear_tool_uses_20250919: BetaCapabilitySupport or null`

    Whether the `clear_tool_uses_20250919` strategy is supported.

  - `compact_20260112: BetaCapabilitySupport or null`

    Whether the `compact_20260112` strategy is supported.

  - `supported: boolean`

    Whether this capability is supported by the model.
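
Each strategy entry can be `null`, so reading `supported` directly can fail. The sketch below lists the usable strategies; the helper name and sample object are hypothetical, and treating `null` as unsupported is an assumption.

```python
STRATEGIES = (
    "clear_thinking_20251015",
    "clear_tool_uses_20250919",
    "compact_20260112",
)


def available_strategies(context_management):
    """Hypothetical helper: list the strategies the model supports."""
    if not context_management["supported"]:
        return []
    return [
        name
        for name in STRATEGIES
        # Assumption: a null entry is treated as "not supported".
        if (context_management.get(name) or {}).get("supported", False)
    ]


sample = {
    "supported": True,
    "clear_thinking_20251015": None,
    "clear_tool_uses_20250919": {"supported": True},
    "compact_20260112": {"supported": False},
}
print(available_strategies(sample))
# ['clear_tool_uses_20250919']
```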

### Beta Effort Capability

- `BetaEffortCapability object`

  Effort (`reasoning_effort`) capability details.

  - `high: BetaCapabilitySupport`

    Whether the model supports the `high` effort level.

    - `supported: boolean`

      Whether this capability is supported by the model.

  - `low: BetaCapabilitySupport`

    Whether the model supports the `low` effort level.

  - `max: BetaCapabilitySupport`

    Whether the model supports the `max` effort level.

  - `medium: BetaCapabilitySupport`

    Whether the model supports the `medium` effort level.

  - `supported: boolean`

    Whether this capability is supported by the model.

  - `xhigh: BetaCapabilitySupport or null`

    Whether the model supports the `xhigh` effort level.
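
One way to use these entries is to step down from a requested level to the nearest level the model supports. This is a sketch under two assumptions: the levels rank `low`, `medium`, `high`, `xhigh`, `max` from lowest to highest, and a `null` entry counts as unsupported. The names `LEVELS` and `pick_effort` and the sample object are hypothetical.

```python
from typing import Optional

# Assumption: effort levels ordered from lowest to highest.
LEVELS = ["low", "medium", "high", "xhigh", "max"]


def pick_effort(effort: dict, requested: str) -> Optional[str]:
    """Hypothetical helper: highest supported level at or below `requested`."""
    if not effort["supported"]:
        return None
    # Walk down from the requested level toward the lowest one.
    for level in reversed(LEVELS[: LEVELS.index(requested) + 1]):
        entry = effort.get(level)
        # Assumption: a null entry counts as unsupported.
        if entry is not None and entry["supported"]:
            return level
    return None


# Hypothetical sample data, not a real API response.
sample = {
    "low": {"supported": True},
    "medium": {"supported": True},
    "high": {"supported": True},
    "xhigh": None,
    "max": {"supported": False},
    "supported": True,
}
print(pick_effort(sample, "max"))  # high
```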

### Beta Model Capabilities

- `BetaModelCapabilities object`

  Model capability information.

  - `async_tools: BetaCapabilitySupport`

    Whether the model accepts async tools: the `wait_20261101` tool, a `tool_result` whose `status` is `running`, and later results for the same tool call. When `supported` is false, this model returns a 400 error for a request that uses any of them.

    - `supported: boolean`

      Whether this capability is supported by the model.

  - `batch: BetaCapabilitySupport`

    Whether the model supports the Batch API.

  - `citations: BetaCapabilitySupport`

    Whether the model supports citation generation.

  - `code_execution: BetaCapabilitySupport`

    Whether code that the model runs in the code execution tool can call the request's other tools, as in programmatic tool calling and dynamic filtering for web search and web fetch. Support for the code execution tool itself is in `server_tools.code_execution`.

  - `compaction: BetaCompactionCapability or null`

    Server-side compaction support (the top-level `compaction` parameter) and the accepted `compaction.type` values.

    - `summarize: BetaCapabilitySupport`

      Whether the `summarize` compaction type is supported.

    - `supported: boolean`

      Whether this capability is supported by the model.

  - `context_management: BetaContextManagementCapability`

    Context management support and available strategies.

    - `clear_thinking_20251015: BetaCapabilitySupport or null`

      Whether the `clear_thinking_20251015` strategy is supported.

    - `clear_tool_uses_20250919: BetaCapabilitySupport or null`

      Whether the `clear_tool_uses_20250919` strategy is supported.

    - `compact_20260112: BetaCapabilitySupport or null`

      Whether the `compact_20260112` strategy is supported.

    - `supported: boolean`

      Whether this capability is supported by the model.

  - `effort: BetaEffortCapability`

    Effort (`reasoning_effort`) support and available levels.

    - `high: BetaCapabilitySupport`

      Whether the model supports the `high` effort level.

    - `low: BetaCapabilitySupport`

      Whether the model supports the `low` effort level.

    - `max: BetaCapabilitySupport`

      Whether the model supports the `max` effort level.

    - `medium: BetaCapabilitySupport`

      Whether the model supports the `medium` effort level.

    - `supported: boolean`

      Whether this capability is supported by the model.

    - `xhigh: BetaCapabilitySupport or null`

      Whether the model supports the `xhigh` effort level.

  - `image_input: BetaCapabilitySupport`

    Whether the model accepts image content blocks.

  - `pdf_input: BetaCapabilitySupport`

    Whether the model accepts PDF content blocks.

  - `server_tools: BetaServerToolsCapability`

    Whether this model supports the web search and code execution server tools. `supported` is true when the model supports at least one of the tools. A supported tool can still be rejected for your organization, for example when an admin has turned web search off.

    - `code_execution: BetaCapabilitySupport`

      Whether the model supports the code execution tool: true when the model supports at least one version of the tool, not necessarily every version.

    - `supported: boolean`

      Whether this capability is supported by the model.

    - `web_search: BetaCapabilitySupport`

      Whether the model supports the web search tool: true when the model supports at least one version of the tool, not necessarily every version.

  - `structured_outputs: BetaCapabilitySupport`

    Whether the model supports structured output, JSON mode, and strict tool schemas.

  - `thinking: BetaThinkingCapability`

    Thinking capability and supported type configurations.

    - `supported: boolean`

      Whether this capability is supported by the model.

    - `types: BetaThinkingTypes`

      Supported thinking type configurations.

      - `adaptive: BetaCapabilitySupport`

        Whether the model accepts thinking with type `adaptive` (the model decides whether and how much to think).

      - `between_tools: BetaCapabilitySupport`

        Whether the model accepts thinking with type `between_tools` (thinking is turned off, and any short progress updates the model writes between tool calls come back as thinking blocks). `supported` is false exactly when a request that sends this type gets a 400 error from this model. A request that sends `between_tools` can still be rejected for another reason, such as an effort level the model does not allow with thinking off.

      - `disabled: BetaCapabilitySupport`

        Whether the model accepts thinking with type `disabled` (thinking turned off). `supported` is false exactly when a request that sends this type gets a 400 error from this model, and true on a model that does not support thinking. A request that sends `disabled` can still be rejected for another reason, such as an effort level the model does not allow with thinking off.

      - `enabled: BetaCapabilitySupport`

        Whether the model accepts thinking with type `enabled` (extended thinking with a caller-set `budget_tokens`).
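
Capabilities nest to different depths, and similar names can mean different things: `code_execution` covers calling other tools from executed code, while `server_tools.code_execution` covers the tool itself. A minimal sketch of checking a list of requirements by dotted path follows. The function name `missing_capabilities` and the sample object are hypothetical, and treating an absent or `null` entry as unsupported is an assumption.

```python
from typing import List


def missing_capabilities(capabilities: dict, required: List[str]) -> List[str]:
    """Hypothetical helper: return the required paths the model lacks."""
    missing = []
    for path in required:
        node = capabilities
        # Descend one key at a time; stay at None once a level is absent or null.
        for key in path.split("."):
            node = node.get(key) if node is not None else None
        # Assumption: an absent or null entry counts as unsupported.
        if node is None or not node["supported"]:
            missing.append(path)
    return missing


# Hypothetical, partial sample data, not a real API response.
sample = {
    "code_execution": {"supported": False},
    "compaction": None,
    "server_tools": {
        "code_execution": {"supported": True},
        "supported": True,
        "web_search": {"supported": True},
    },
}
needs = ["server_tools.code_execution", "code_execution", "compaction.summarize"]
print(missing_capabilities(sample, needs))  # ['code_execution', 'compaction.summarize']
```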

### Beta Model Info

- `BetaModelInfo object`

  - `type: "model"`

    Object type.

    For Models, this is always `"model"`.

    default: model

  - `id: string`

    Unique model identifier.

  - `allowed_fallback_models: array of string or null`

    Model IDs this model accepts as `fallbacks[i].model` on the Messages API. An empty list means the `fallbacks` parameter is not supported when this model is the primary model.

  - `capabilities: BetaModelCapabilities or null`

    Object mapping capability names to their support details. Keys are always present for all known capabilities.

    - `async_tools: BetaCapabilitySupport`

      Whether the model accepts async tools: the `wait_20261101` tool, a `tool_result` whose `status` is `running`, and later results for the same tool call. When `supported` is false, this model returns a 400 error for a request that uses any of them.

      - `supported: boolean`

        Whether this capability is supported by the model.

    - `batch: BetaCapabilitySupport`

      Whether the model supports the Batch API.

    - `citations: BetaCapabilitySupport`

      Whether the model supports citation generation.

    - `code_execution: BetaCapabilitySupport`

      Whether code that the model runs in the code execution tool can call the request's other tools, as in programmatic tool calling and dynamic filtering for web search and web fetch. Support for the code execution tool itself is in `server_tools.code_execution`.

    - `compaction: BetaCompactionCapability or null`

      Server-side compaction support (the top-level `compaction` parameter) and the accepted `compaction.type` values.

      - `summarize: BetaCapabilitySupport`

        Whether the `summarize` compaction type is supported.

      - `supported: boolean`

        Whether this capability is supported by the model.

    - `context_management: BetaContextManagementCapability`

      Context management support and available strategies.

      - `clear_thinking_20251015: BetaCapabilitySupport or null`

        Whether the `clear_thinking_20251015` strategy is supported.

      - `clear_tool_uses_20250919: BetaCapabilitySupport or null`

        Whether the `clear_tool_uses_20250919` strategy is supported.

      - `compact_20260112: BetaCapabilitySupport or null`

        Whether the `compact_20260112` strategy is supported.

      - `supported: boolean`

        Whether this capability is supported by the model.

    - `effort: BetaEffortCapability`

      Effort (`reasoning_effort`) support and available levels.

      - `high: BetaCapabilitySupport`

        Whether the model supports the `high` effort level.

      - `low: BetaCapabilitySupport`

        Whether the model supports the `low` effort level.

      - `max: BetaCapabilitySupport`

        Whether the model supports the `max` effort level.

      - `medium: BetaCapabilitySupport`

        Whether the model supports the `medium` effort level.

      - `supported: boolean`

        Whether this capability is supported by the model.

      - `xhigh: BetaCapabilitySupport or null`

        Whether the model supports the `xhigh` effort level.

    - `image_input: BetaCapabilitySupport`

      Whether the model accepts image content blocks.

    - `pdf_input: BetaCapabilitySupport`

      Whether the model accepts PDF content blocks.

    - `server_tools: BetaServerToolsCapability`

      Whether this model supports the web search and code execution server tools. `supported` is true when the model supports at least one of the tools. A supported tool can still be rejected for your organization, for example when an admin has turned web search off.

      - `code_execution: BetaCapabilitySupport`

        Whether the model supports the code execution tool: true when the model supports at least one version of the tool, not necessarily every version.

      - `supported: boolean`

        Whether this capability is supported by the model.

      - `web_search: BetaCapabilitySupport`

        Whether the model supports the web search tool: true when the model supports at least one version of the tool, not necessarily every version.

    - `structured_outputs: BetaCapabilitySupport`

      Whether the model supports structured output, JSON mode, and strict tool schemas.

    - `thinking: BetaThinkingCapability`

      Thinking capability and supported type configurations.

      - `supported: boolean`

        Whether this capability is supported by the model.

      - `types: BetaThinkingTypes`

        Supported thinking type configurations.

        - `adaptive: BetaCapabilitySupport`

          Whether the model accepts thinking with type `adaptive` (the model decides whether and how much to think).

        - `between_tools: BetaCapabilitySupport`

          Whether the model accepts thinking with type `between_tools` (thinking is turned off, and any short progress updates the model writes between tool calls come back as thinking blocks). `supported` is false exactly when a request that sends this type gets a 400 error from this model. A request that sends `between_tools` can still be rejected for another reason, such as an effort level the model does not allow with thinking off.

        - `disabled: BetaCapabilitySupport`

          Whether the model accepts thinking with type `disabled` (thinking turned off). `supported` is false exactly when a request that sends this type gets a 400 error from this model, and true on a model that does not support thinking. A request that sends `disabled` can still be rejected for another reason, such as an effort level the model does not allow with thinking off.

        - `enabled: BetaCapabilitySupport`

          Whether the model accepts thinking with type `enabled` (extended thinking with a caller-set `budget_tokens`).

  - `created_at: string`

    RFC 3339 datetime string representing the time at which the model was released. May be set to an epoch value if the release date is unknown.

    format: date-time

  - `deprecated_at: string or null`

    RFC 3339 datetime string representing the time of the model's most recent deprecation. Populated for `deprecated` and `retired` models; `null` while the model is `active`.

    format: date-time

  - `display_name: string`

    A human-readable name for the model.

  - `lifecycle: "active" or "deprecated" or "retired"`

    The model's current lifecycle stage.

    - `active`: The model is available for use, open to new adopters, and not scheduled for retirement.
    - `deprecated`: The model remains callable for organizations with existing access, but is headed for retirement and closed to new adopters.
    - `retired`: The model is no longer available for use; inference requests naming it fail. It remains in the catalogue as the historical record of its retirement.

    default: active

    - `"active"`

    - `"deprecated"`

    - `"retired"`

  - `line: BetaModelLine or null`

    The model line this model belongs to, such as `opus` for both Claude Opus 4.5 and Claude Opus 4.6. More lines may be added. `null` when the model belongs to no line; do not infer a line from the `id`.

    - `"haiku"`

    - `"sonnet"`

    - `"opus"`

    - `"fable"`

    - `"mythos"`

  - `max_input_tokens: number or null`

    Maximum input context window size in tokens for this model.

  - `max_tokens: number or null`

    Maximum value for the `max_tokens` parameter when using this model.

  - `retires_at: string or null`

    RFC 3339 datetime string representing the model's currently scheduled retirement date; `null` while the model is `active` or while no retirement is scheduled. The schedule can be revised until retirement occurs. A past date on a `deprecated` model means retirement is overdue, not that it has occurred: `lifecycle` is the retirement signal.

    format: date-time
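
Since `lifecycle` is the retirement signal and `retires_at` is only a schedule, a client should check `lifecycle` first. A minimal sketch of that ordering follows; the function name `retirement_status`, its return labels, and the sample dates are hypothetical.

```python
from datetime import datetime, timezone


def retirement_status(model: dict, now: datetime) -> str:
    """Hypothetical helper: summarize retirement state. `now` must be timezone-aware."""
    # lifecycle decides whether retirement has occurred; the date does not.
    if model["lifecycle"] == "retired":
        return "retired"
    if model["retires_at"] is None:
        return "not scheduled"
    # Before Python 3.11, fromisoformat does not accept a trailing "Z".
    retires_at = datetime.fromisoformat(model["retires_at"].replace("Z", "+00:00"))
    return "overdue" if retires_at <= now else "scheduled"


# Hypothetical sample data, not a real API response.
sample = {"lifecycle": "deprecated", "retires_at": "2030-01-01T00:00:00Z"}
print(retirement_status(sample, datetime(2030, 6, 1, tzinfo=timezone.utc)))  # overdue
```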

### Beta Model Line

- `BetaModelLine = "haiku" or "sonnet" or "opus" or 2 more`

  A Claude model line, such as `opus` or `sonnet`. More lines may be added as new values.

  - `"haiku"`

  - `"sonnet"`

  - `"opus"`

  - `"fable"`

  - `"mythos"`
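
Because new lines may be added, it is safer to treat `line` as an open string than as a fixed set. This sketch picks the newest model in each line, assuming the input keeps the List Models order (more recently released models first). The function name `newest_per_line` and the model IDs are hypothetical.

```python
from typing import Dict, List


def newest_per_line(models: List[dict]) -> Dict[str, str]:
    """Hypothetical helper: map each line to its first listed model ID."""
    newest = {}
    # Assumption: `models` is still in List Models order, newest first.
    for model in models:
        line = model["line"]
        if line is None:
            continue  # No line; do not infer one from the id.
        # setdefault keeps the first ID seen and accepts unfamiliar line values.
        newest.setdefault(line, model["id"])
    return newest


# Hypothetical model IDs, not a real API response.
sample = [
    {"id": "model-c", "line": "opus"},
    {"id": "model-b", "line": None},
    {"id": "model-a", "line": "opus"},
]
print(newest_per_line(sample))  # {'opus': 'model-c'}
```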

### Beta Server Tools Capability

- `BetaServerToolsCapability object`

  Web search and code execution tool support, with one entry per tool.

  - `code_execution: BetaCapabilitySupport`

    Whether the model supports the code execution tool: true when the model supports at least one version of the tool, not necessarily every version.

    - `supported: boolean`

      Whether this capability is supported by the model.

  - `supported: boolean`

    Whether this capability is supported by the model.

  - `web_search: BetaCapabilitySupport`

    Whether the model supports the web search tool: true when the model supports at least one version of the tool, not necessarily every version.
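
Model support alone does not guarantee that a tool is accepted, since an organization can turn a tool off. A minimal sketch of combining the two checks follows. The function name `candidate_tools` is hypothetical, and `disabled_by_org` is an assumed client-side setting, not a field this API returns.

```python
from typing import List, Set


def candidate_tools(server_tools: dict, disabled_by_org: Set[str]) -> List[str]:
    """Hypothetical helper: server tools worth attempting for this model."""
    # `disabled_by_org` is an assumed client-side setting, not an API field.
    return [
        name
        for name in ("code_execution", "web_search")
        if server_tools[name]["supported"] and name not in disabled_by_org
    ]


# Hypothetical sample data, not a real API response.
sample = {
    "code_execution": {"supported": True},
    "supported": True,
    "web_search": {"supported": True},
}
print(candidate_tools(sample, {"web_search"}))  # ['code_execution']
```

The result names tools, not tool versions, so a request for a specific version can still be rejected.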

### Beta Thinking Capability

- `BetaThinkingCapability object`

  Thinking capability details.

  - `supported: boolean`

    Whether this capability is supported by the model.

  - `types: BetaThinkingTypes`

    Supported thinking type configurations.

    - `adaptive: BetaCapabilitySupport`

      Whether the model accepts thinking with type `adaptive` (the model decides whether and how much to think).

      - `supported: boolean`

        Whether this capability is supported by the model.

    - `between_tools: BetaCapabilitySupport`

      Whether the model accepts thinking with type `between_tools` (thinking is turned off, and any short progress updates the model writes between tool calls come back as thinking blocks). `supported` is false exactly when a request that sends this type gets a 400 error from this model. A request that sends `between_tools` can still be rejected for another reason, such as an effort level the model does not allow with thinking off.

    - `disabled: BetaCapabilitySupport`

      Whether the model accepts thinking with type `disabled` (thinking turned off). `supported` is false exactly when a request that sends this type gets a 400 error from this model, and true on a model that does not support thinking. A request that sends `disabled` can still be rejected for another reason, such as an effort level the model does not allow with thinking off.

    - `enabled: BetaCapabilitySupport`

      Whether the model accepts thinking with type `enabled` (extended thinking with a caller-set `budget_tokens`).
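
These fields can drive the choice of a `thinking` value for a request. In this sketch, preferring `adaptive` over `enabled` is an assumed client policy, and the function name `thinking_on`, the sample object, and the budget value are hypothetical.

```python
from typing import Optional


def thinking_on(thinking: dict, budget_tokens: int) -> Optional[dict]:
    """Hypothetical helper: build a `thinking` value that allows thinking."""
    if not thinking["supported"]:
        return None
    types = thinking["types"]
    # Assumed policy: let the model decide how much to think when it can.
    if types["adaptive"]["supported"]:
        return {"type": "adaptive"}
    # Otherwise use extended thinking with a caller-set budget.
    if types["enabled"]["supported"]:
        return {"type": "enabled", "budget_tokens": budget_tokens}
    return None


# Hypothetical sample data, not a real API response.
sample = {
    "supported": True,
    "types": {
        "adaptive": {"supported": False},
        "between_tools": {"supported": False},
        "disabled": {"supported": True},
        "enabled": {"supported": True},
    },
}
print(thinking_on(sample, 2048))  # {'type': 'enabled', 'budget_tokens': 2048}
```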

### Beta Thinking Types

- `BetaThinkingTypes object`

  Which `thinking.type` values the model accepts on requests. Read each key on its own: for example, `enabled` can be false while `disabled` is true.

  - `adaptive: BetaCapabilitySupport`

    Whether the model accepts thinking with type `adaptive` (the model decides whether and how much to think).

    - `supported: boolean`

      Whether this capability is supported by the model.

  - `between_tools: BetaCapabilitySupport`

    Whether the model accepts thinking with type `between_tools` (thinking is turned off, and any short progress updates the model writes between tool calls come back as thinking blocks). `supported` is false exactly when a request that sends this type gets a 400 error from this model. A request that sends `between_tools` can still be rejected for another reason, such as an effort level the model does not allow with thinking off.

  - `disabled: BetaCapabilitySupport`

    Whether the model accepts thinking with type `disabled` (thinking turned off). `supported` is false exactly when a request that sends this type gets a 400 error from this model, and true on a model that does not support thinking. A request that sends `disabled` can still be rejected for another reason, such as an effort level the model does not allow with thinking off.

  - `enabled: BetaCapabilitySupport`

    Whether the model accepts thinking with type `enabled` (extended thinking with a caller-set `budget_tokens`).
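
Both `disabled` and `between_tools` turn thinking off, and each key has to be read on its own. A minimal sketch of choosing between them follows. Preferring `disabled` is an assumed client policy, and the function name `thinking_off_type` and the sample object are hypothetical.

```python
from typing import Optional


def thinking_off_type(types: dict) -> Optional[str]:
    """Hypothetical helper: pick an accepted thinking.type that turns thinking off."""
    # Assumed policy: try "disabled" first, then "between_tools".
    for name in ("disabled", "between_tools"):
        # Each key is checked directly; nothing is inferred from the other keys.
        if types[name]["supported"]:
            return name
    return None


# Hypothetical sample data, not a real API response.
sample = {
    "adaptive": {"supported": True},
    "between_tools": {"supported": True},
    "disabled": {"supported": False},
    "enabled": {"supported": False},
}
print(thinking_off_type(sample))  # between_tools
```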