---
title: Notices
url: https://platform.claude.com/docs/en/api/beta/compliance/review/notices
---

# Notices

## List Review Notices

**GET** `/v1/compliance/review/notices`

List the notices that Anthropic has sent to the organizations the API key can access, newest first by default. A notice is returned only if the API key can read every case in its `case_ids`.

To poll for new notices, store the largest `created_at` you have read and send it as `created_at[gte]` on the next request. That filter can return notices you have already seen, so deduplicate results by `id`. Read every page, and store the new largest `created_at` only after the last page.
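
A minimal sketch of this polling loop follows. It assumes `jq` is installed and `ANTHROPIC_API_KEY` is set. The function names and the state files are hypothetical.

```bash
# Hypothetical state directory: holds the stored `created_at` and the IDs already seen.
STATE_DIR="${STATE_DIR:-.notice-poll}"

# Hypothetical helper: GET the list endpoint; extra arguments become query parameters.
fetch_notices() {
  curl -sS --fail -G https://api.anthropic.com/v1/compliance/review/notices \
      -H 'anthropic-version: 2026-10-21' \
      -H "Authorization: Bearer $ANTHROPIC_API_KEY" "$@"
}

# Hypothetical helper: print the ID of each notice not seen in an earlier poll.
poll_notices() {
  local since max page="" body id created args
  mkdir -p "$STATE_DIR"
  touch "$STATE_DIR/since" "$STATE_DIR/seen_ids"
  since=$(cat "$STATE_DIR/since")
  max=$since
  while :; do
    args=(--data-urlencode "limit=100" --data-urlencode "order=asc")
    # %5B and %5D are the encoded brackets in created_at[gte].
    if [[ -n $since ]]; then args+=(--data-urlencode "created_at%5Bgte%5D=$since"); fi
    if [[ -n $page ]]; then args+=(--data-urlencode "page=$page"); fi
    body=$(fetch_notices "${args[@]}") || return 1
    while read -r id created; do
      # With order=asc (oldest first), the last notice read has the largest `created_at`.
      max=$created
      if ! grep -qxF "$id" "$STATE_DIR/seen_ids"; then
        echo "$id"
        echo "$id" >> "$STATE_DIR/seen_ids"
      fi
    done < <(jq -r '.data[] | "\(.id) \(.created_at)"' <<<"$body")
    page=$(jq -r '.next_page // empty' <<<"$body")
    if [[ -z $page ]]; then break; fi
  done
  # Save the new largest value only after the last page has been read.
  printf '%s\n' "$max" > "$STATE_DIR/since"
}
```

If a request fails partway through, the stored value is left unchanged, so the next call to `poll_notices` rereads the same range and the ID check skips the notices it already printed.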

An Admin API key with the `read:compliance_review_cases` scope can call this endpoint.

### Query parameters

- `case_id: optional string`

  Return only notices whose `case_ids` include this case (`rvc_...`). If the API key can't read the case, the response contains an empty list.

- `"created_at[gt]": optional string`

  Return only notices whose `created_at` is after this time.

  format: date-time

- `"created_at[gte]": optional string`

  Return notices whose `created_at` is at or after this time. Notices slightly older than this time are also returned so that polling doesn't miss a notice.

  format: date-time

- `"created_at[lt]": optional string`

  Return only notices whose `created_at` is before this time.

  format: date-time

- `"created_at[lte]": optional string`

  Return only notices whose `created_at` is at or before this time.

  format: date-time

- `limit: optional number`

  Number of notices to return per page, between 1 and 100. Defaults to 20.

  format: int32

- `order: optional BetaComplianceReviewOrder`

  Sort direction, by `created_at` and then by `id`. Defaults to `desc`.

  - `"asc"`

    Oldest first.

  - `"desc"`

    Newest first.

- `page: optional string`

  Opaque cursor from a previous response's `next_page`. Omit it to get the first page. A cursor works only with the same filters and sort order as the request that returned it.
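
The parameters above can be combined as in this sketch, which requests one page of a case's notices inside a time window, oldest first. It assumes that the filters can be used together in one request and that `ANTHROPIC_API_KEY` is set; the function name is hypothetical.

```bash
# Hypothetical helper. Usage: list_case_notices CASE_ID AFTER BEFORE [PAGE_CURSOR]
list_case_notices() {
  local case_id=$1 after=$2 before=$3 page=${4:-}
  # Assumption: these filters can be combined. %5B and %5D are encoded brackets.
  local args=(
    --data-urlencode "case_id=$case_id"
    --data-urlencode "created_at%5Bgt%5D=$after"
    --data-urlencode "created_at%5Blt%5D=$before"
    --data-urlencode "order=asc"
  )
  # Send the cursor only for pages after the first.
  if [[ -n $page ]]; then args+=(--data-urlencode "page=$page"); fi
  curl -sS --fail -G https://api.anthropic.com/v1/compliance/review/notices \
      -H 'anthropic-version: 2026-10-21' \
      -H "Authorization: Bearer $ANTHROPIC_API_KEY" "${args[@]}"
}
```

Building every page's request in one function keeps the filters and sort order identical across pages, which the cursor requires.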

### Headers

- `"anthropic-version": optional string`

  The version of the Claude API you want to use.

  Read more about [versioning and our version history](https://platform.claude.com/docs/en/api/versioning?sdk=http).

- `"anthropic-beta": optional array of AnthropicBeta`

  Optional header that specifies one or more beta versions to use.

  - `string`

  - `"computer-use-2024-10-22"`

  - `"computer-use-2025-01-24"`

  - `"output-128k-2025-02-19"`

  - `"mcp-client-2025-04-04"`

  - `"mcp-client-2025-11-20"`

  - `"dev-full-thinking-2025-05-14"`

  - `"interleaved-thinking-2025-05-14"`

  - `"code-execution-2025-05-22"`

  - `"context-1m-2025-08-07"`

  - `"context-management-2025-06-27"`

  - `"model-context-window-exceeded-2025-08-26"`

  - `"fast-mode-2026-02-01"`

  - `"output-300k-2026-03-24"`

  - `"user-profiles-2026-03-24"`

  - `"user-profiles-2026-08-18"`

  - `"user-profiles-2026-09-04"`

  - `"advisor-tool-2026-03-01"`

  - `"managed-agents-2026-04-01"`

  - `"dreaming-2026-04-21"`

  - `"thinking-token-count-2026-05-13"`

  - `"server-side-fallback-2026-06-01"`

  - `"server-side-fallback-2026-07-01"`

  - `"fallback-credit-2026-06-01"`

  - `"fallback-credit-2026-07-01"`

  - `"agent-memory-2026-07-22"`

  - `"mid-conversation-tool-changes-2026-07-01"`

  - `"compact-2026-01-12"`

  - `"computer-use-2025-11-24"`

  - `"mcp-tunnels-2026-06-22"`

  - `"structured-outputs-2025-11-13"`

  - `"task-budgets-2026-03-13"`

  - `"thinking-display-updates-2026-08-18"`

  - `"mid-conversation-output-config-2026-07-01"`

  - `"thinking-binding-controls-2026-08-01"`

  - `"mid-conversation-system-clear-at-2026-08-21"`

  - `"compact-2026-09-04"`

  - `"inline-tools-2026-09-15"`

  - `"mcp-client-2026-09-15"`

  - `"ce-plugins-2026-09-01"`

  - `"spend-limit-reads-2026-09-26"`

  - `"telemetry-destinations-2026-08-11"`

  - `"webhooks-2026-10-07"`

  - `"admin-user-sign-out-2026-10-08"`

  - `"message-threads-2026-08-12"`

  - `"analytics-usage-cost-2026-08-24"`

  - `"experimental-claude-tag-2026-10-21"`

  - `"admin-ip-allowlist-2026-10-22"`

  - `"ce-claude-code-managed-settings-2026-10-06"`

  - `"ce-connectors-2026-09-16"`

  - `"ce-project-tags-2026-10-09"`

  - `"efs-2026-10-01"`

  - `"google-managed-data-controls-2026-09-01"`

  - `"mcp-client-2026-11-21"`

  - `"platform-efs-attestation-2026-11-05"`

  - `"resumption-2026-10-08"`

  - `"thinking-display-titles-2026-12-01"`

  - `"user-profiles-billing-2026-10-01"`

### Returns

- `data: array of BetaComplianceReviewNotice`

  The notices on this page.

  - `type: "compliance_review_notice"`

    The object type, always `compliance_review_notice`.

  - `id: string`

    The unique ID of the notice (`rvn_...`).

  - `case_ids: array of string`

    The IDs of the cases that the notice is about (`rvc_...`). Empty when the notice is about the whole organization.

  - `created_at: string`

    When Anthropic sent the notice.

    format: date-time

  - `kind: BetaComplianceReviewNoticeKind`

    What kind of notice this is.

    - `BetaComplianceReviewNoticeKindResponseRequested object`

      Anthropic asks the organization to respond to the cases in the notice's `case_ids`.

      - `type: "response_requested"`

    - `BetaComplianceReviewNoticeKindWarning object`

      Anthropic warns the organization. If the notice needs an answer, its `message` explains how to reply.

      - `type: "warning"`

    - `BetaComplianceReviewNoticeKindQuestion object`

      Anthropic asks the organization a question. The notice's `message` explains how to reply.

      - `type: "question"`

    - `BetaComplianceReviewNoticeKindActionTaken object`

      Anthropic took an action, such as a suspension. If the notice needs an answer, its `message` explains how to reply.

      - `type: "action_taken"`

      - `action: BetaComplianceReviewNoticeAction`

        The action that Anthropic took.

        - `BetaComplianceReviewWarningLetterAction object`

          Anthropic emailed the organization a warning.

          - `type: "warning_letter"`

        - `BetaComplianceReviewOrganizationBannedAction object`

          Anthropic suspended the whole organization.

          - `type: "organization_banned"`

        - `BetaComplianceReviewOtherAction object`

          Only the notice's `message` names the action.

          - `type: "other"`

  - `message: string`

    The text of the notice.

  - `organization_id: string`

    The UUID of the organization that the notice is for.

  - `respond_by: string or null`

    The time by which Anthropic asks for an answer. Null when there is no deadline. Missing this deadline doesn't change any case, and the window for responding to a case can close before this time.

    format: date-time

- `next_page: string or null`

  Cursor for the next page. Null on the last page.
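
As a sketch of reading these fields, the function below prints one tab-separated row per notice and covers the two empty cases: an empty `case_ids` and a null `respond_by`. It assumes `jq` is installed; the function name and the `organization` and `no deadline` labels are hypothetical.

```bash
# Hypothetical helper: read a list response on stdin and print
# id, kind, scope, and deadline for each notice.
summarize_notices() {
  jq -r '.data[]
    | [ .id,
        .kind.type,
        # Empty case_ids means the notice is about the whole organization.
        (if (.case_ids | length) == 0 then "organization" else (.case_ids | join(",")) end),
        # A null respond_by means there is no deadline.
        (.respond_by // "no deadline") ]
    | @tsv'
}
```

To use it, pipe the body of a list request into `summarize_notices`.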

### Example

```bash
curl https://api.anthropic.com/v1/compliance/review/notices \
    -H 'anthropic-version: 2026-10-21' \
    -H "Authorization: Bearer $ANTHROPIC_API_KEY"
```

#### Response (200)

```json
{
  "data": [
    {
      "id": "id",
      "case_ids": [
        "string"
      ],
      "created_at": "2019-12-27T18:11:19.117Z",
      "kind": {
        "type": "response_requested"
      },
      "message": "message",
      "organization_id": "organization_id",
      "respond_by": "2019-12-27T18:11:19.117Z",
      "type": "compliance_review_notice"
    }
  ],
  "next_page": "next_page"
}
```

### Example (Claude Platform on AWS)

```bash
curl "https://aws-external-anthropic.${AWS_REGION}.api.aws/v1/compliance/review/notices" \
    -H 'anthropic-version: 2026-10-21' \
    --aws-sigv4 "aws:amz:${AWS_REGION}:aws-external-anthropic" \
    --user "${AWS_ACCESS_KEY_ID}:${AWS_SECRET_ACCESS_KEY}" \
    -H "x-amz-security-token: $AWS_SESSION_TOKEN" \
    -H "anthropic-workspace-id: $ANTHROPIC_AWS_WORKSPACE_ID"
```

### Example (Google Cloud, Anthropic managed)

```bash
curl "https://claude.googleapis.com/v1/projects/${ANTHROPIC_GOOGLE_CLOUD_PROJECT}/locations/global/claudeOrganization/invoke/v1/compliance/review/notices" \
    -H 'anthropic-version: 2026-10-21' \
    -H "Authorization: Bearer $(gcloud auth application-default print-access-token)"
```

## Get Review Notice

**GET** `/v1/compliance/review/notices/{notice_id}`

Read one review notice.

Requesting a notice that the API key can't list returns the same 404 as requesting a notice that doesn't exist.
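
Because the two cases look the same, a client can't tell them apart and might report them together. This sketch does that by checking the HTTP status. It assumes `ANTHROPIC_API_KEY` is set; the function name and its exit codes are hypothetical.

```bash
# Hypothetical helper: print the notice JSON on success.
# Returns 2 on a 404 and 1 on any other failure (illustrative exit codes).
get_notice() {
  local response code
  # -w appends the HTTP status code on its own final line.
  response=$(curl -sS -w '\n%{http_code}' \
      "https://api.anthropic.com/v1/compliance/review/notices/$1" \
      -H 'anthropic-version: 2026-10-21' \
      -H "Authorization: Bearer $ANTHROPIC_API_KEY") || return 1
  code=${response##*$'\n'}
  case $code in
    200) printf '%s\n' "${response%$'\n'*}" ;;
    404) echo "notice $1 doesn't exist or isn't visible to this key" >&2; return 2 ;;
    *)   echo "unexpected HTTP status $code" >&2; return 1 ;;
  esac
}
```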

An Admin API key with the `read:compliance_review_cases` scope can call this endpoint.

### Path parameters

- `notice_id: string`

  The ID of the notice (`rvn_...`).

### Headers

- `"anthropic-version": optional string`

  The version of the Claude API you want to use.

  Read more about [versioning and our version history](https://platform.claude.com/docs/en/api/versioning?sdk=http).

- `"anthropic-beta": optional array of AnthropicBeta`

  Optional header that specifies one or more beta versions to use.

  - `string`

  - `"computer-use-2024-10-22"`

  - `"computer-use-2025-01-24"`

  - `"output-128k-2025-02-19"`

  - `"mcp-client-2025-04-04"`

  - `"mcp-client-2025-11-20"`

  - `"dev-full-thinking-2025-05-14"`

  - `"interleaved-thinking-2025-05-14"`

  - `"code-execution-2025-05-22"`

  - `"context-1m-2025-08-07"`

  - `"context-management-2025-06-27"`

  - `"model-context-window-exceeded-2025-08-26"`

  - `"fast-mode-2026-02-01"`

  - `"output-300k-2026-03-24"`

  - `"user-profiles-2026-03-24"`

  - `"user-profiles-2026-08-18"`

  - `"user-profiles-2026-09-04"`

  - `"advisor-tool-2026-03-01"`

  - `"managed-agents-2026-04-01"`

  - `"dreaming-2026-04-21"`

  - `"thinking-token-count-2026-05-13"`

  - `"server-side-fallback-2026-06-01"`

  - `"server-side-fallback-2026-07-01"`

  - `"fallback-credit-2026-06-01"`

  - `"fallback-credit-2026-07-01"`

  - `"agent-memory-2026-07-22"`

  - `"mid-conversation-tool-changes-2026-07-01"`

  - `"compact-2026-01-12"`

  - `"computer-use-2025-11-24"`

  - `"mcp-tunnels-2026-06-22"`

  - `"structured-outputs-2025-11-13"`

  - `"task-budgets-2026-03-13"`

  - `"thinking-display-updates-2026-08-18"`

  - `"mid-conversation-output-config-2026-07-01"`

  - `"thinking-binding-controls-2026-08-01"`

  - `"mid-conversation-system-clear-at-2026-08-21"`

  - `"compact-2026-09-04"`

  - `"inline-tools-2026-09-15"`

  - `"mcp-client-2026-09-15"`

  - `"ce-plugins-2026-09-01"`

  - `"spend-limit-reads-2026-09-26"`

  - `"telemetry-destinations-2026-08-11"`

  - `"webhooks-2026-10-07"`

  - `"admin-user-sign-out-2026-10-08"`

  - `"message-threads-2026-08-12"`

  - `"analytics-usage-cost-2026-08-24"`

  - `"experimental-claude-tag-2026-10-21"`

  - `"admin-ip-allowlist-2026-10-22"`

  - `"ce-claude-code-managed-settings-2026-10-06"`

  - `"ce-connectors-2026-09-16"`

  - `"ce-project-tags-2026-10-09"`

  - `"efs-2026-10-01"`

  - `"google-managed-data-controls-2026-09-01"`

  - `"mcp-client-2026-11-21"`

  - `"platform-efs-attestation-2026-11-05"`

  - `"resumption-2026-10-08"`

  - `"thinking-display-titles-2026-12-01"`

  - `"user-profiles-billing-2026-10-01"`

### Returns

- `BetaComplianceReviewNotice object`

  A message from Anthropic to an organization about its review cases or about the organization as a whole, such as a request to respond by a date, a warning, or a question. A notice doesn't change after Anthropic sends it.

  - `type: "compliance_review_notice"`

    The object type, always `compliance_review_notice`.

  - `id: string`

    The unique ID of the notice (`rvn_...`).

  - `case_ids: array of string`

    The IDs of the cases that the notice is about (`rvc_...`). Empty when the notice is about the whole organization.

  - `created_at: string`

    When Anthropic sent the notice.

    format: date-time

  - `kind: BetaComplianceReviewNoticeKind`

    What kind of notice this is.

    - `BetaComplianceReviewNoticeKindResponseRequested object`

      Anthropic asks the organization to respond to the cases in the notice's `case_ids`.

      - `type: "response_requested"`

    - `BetaComplianceReviewNoticeKindWarning object`

      Anthropic warns the organization. If the notice needs an answer, its `message` explains how to reply.

      - `type: "warning"`

    - `BetaComplianceReviewNoticeKindQuestion object`

      Anthropic asks the organization a question. The notice's `message` explains how to reply.

      - `type: "question"`

    - `BetaComplianceReviewNoticeKindActionTaken object`

      Anthropic took an action, such as a suspension. If the notice needs an answer, its `message` explains how to reply.

      - `type: "action_taken"`

      - `action: BetaComplianceReviewNoticeAction`

        The action that Anthropic took.

        - `BetaComplianceReviewWarningLetterAction object`

          Anthropic emailed the organization a warning.

          - `type: "warning_letter"`

        - `BetaComplianceReviewOrganizationBannedAction object`

          Anthropic suspended the whole organization.

          - `type: "organization_banned"`

        - `BetaComplianceReviewOtherAction object`

          Only the notice's `message` names the action.

          - `type: "other"`

  - `message: string`

    The text of the notice.

  - `organization_id: string`

    The UUID of the organization that the notice is for.

  - `respond_by: string or null`

    The time by which Anthropic asks for an answer. Null when there is no deadline. Missing this deadline doesn't change any case, and the window for responding to a case can close before this time.

    format: date-time

### Example

```bash
curl "https://api.anthropic.com/v1/compliance/review/notices/$NOTICE_ID" \
    -H 'anthropic-version: 2026-10-21' \
    -H "Authorization: Bearer $ANTHROPIC_API_KEY"
```

#### Response (200)

```json
{
  "id": "id",
  "case_ids": [
    "string"
  ],
  "created_at": "2019-12-27T18:11:19.117Z",
  "kind": {
    "type": "response_requested"
  },
  "message": "message",
  "organization_id": "organization_id",
  "respond_by": "2019-12-27T18:11:19.117Z",
  "type": "compliance_review_notice"
}
```

## Domain types

### Beta Compliance Review Notice

- `BetaComplianceReviewNotice object`

  A message from Anthropic to an organization about its review cases or about the organization as a whole, such as a request to respond by a date, a warning, or a question. A notice doesn't change after Anthropic sends it.

  - `type: "compliance_review_notice"`

    The object type, always `compliance_review_notice`.

  - `id: string`

    The unique ID of the notice (`rvn_...`).

  - `case_ids: array of string`

    The IDs of the cases that the notice is about (`rvc_...`). Empty when the notice is about the whole organization.

  - `created_at: string`

    When Anthropic sent the notice.

    format: date-time

  - `kind: BetaComplianceReviewNoticeKind`

    What kind of notice this is.

    - `BetaComplianceReviewNoticeKindResponseRequested object`

      Anthropic asks the organization to respond to the cases in the notice's `case_ids`.

      - `type: "response_requested"`

    - `BetaComplianceReviewNoticeKindWarning object`

      Anthropic warns the organization. If the notice needs an answer, its `message` explains how to reply.

      - `type: "warning"`

    - `BetaComplianceReviewNoticeKindQuestion object`

      Anthropic asks the organization a question. The notice's `message` explains how to reply.

      - `type: "question"`

    - `BetaComplianceReviewNoticeKindActionTaken object`

      Anthropic took an action, such as a suspension. If the notice needs an answer, its `message` explains how to reply.

      - `type: "action_taken"`

      - `action: BetaComplianceReviewNoticeAction`

        The action that Anthropic took.

        - `BetaComplianceReviewWarningLetterAction object`

          Anthropic emailed the organization a warning.

          - `type: "warning_letter"`

        - `BetaComplianceReviewOrganizationBannedAction object`

          Anthropic suspended the whole organization.

          - `type: "organization_banned"`

        - `BetaComplianceReviewOtherAction object`

          Only the notice's `message` names the action.

          - `type: "other"`

  - `message: string`

    The text of the notice.

  - `organization_id: string`

    The UUID of the organization that the notice is for.

  - `respond_by: string or null`

    The time by which Anthropic asks for an answer. Null when there is no deadline. Missing this deadline doesn't change any case, and the window for responding to a case can close before this time.

    format: date-time

### Beta Compliance Review Notice Action

- `BetaComplianceReviewNoticeAction = BetaComplianceReviewWarningLetterAction or BetaComplianceReviewOrganizationBannedAction or BetaComplianceReviewOtherAction`

  The action that an `action_taken` notice reports. New types can be added, so your code should accept `type` values it doesn't recognize.

  - `BetaComplianceReviewWarningLetterAction object`

    Anthropic emailed the organization a warning.

    - `type: "warning_letter"`

  - `BetaComplianceReviewOrganizationBannedAction object`

    Anthropic suspended the whole organization.

    - `type: "organization_banned"`

  - `BetaComplianceReviewOtherAction object`

    Only the notice's `message` names the action.

    - `type: "other"`
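
One way to accept unfamiliar action types is a default branch that treats them like `other`, as in this sketch. The function name, the output wording, and the choice to fall back to `message` are assumptions.

```bash
# Hypothetical helper: describe an action `type` value in plain words.
describe_action() {
  case $1 in
    warning_letter)      echo "warning emailed" ;;
    organization_banned) echo "organization suspended" ;;
    # Assumption: `other` and any unrecognized type both defer to the notice's message.
    *)                   echo "see message ($1)" ;;
  esac
}
```

The argument would typically come from the notice's `kind.action.type` field.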

### Beta Compliance Review Notice Kind

- `BetaComplianceReviewNoticeKind = BetaComplianceReviewNoticeKindResponseRequested or BetaComplianceReviewNoticeKindWarning or BetaComplianceReviewNoticeKindQuestion or BetaComplianceReviewNoticeKindActionTaken`

  The kind of review notice. New types can be added, so your code should accept `type` values it doesn't recognize.

  - `BetaComplianceReviewNoticeKindResponseRequested object`

    Anthropic asks the organization to respond to the cases in the notice's `case_ids`.

    - `type: "response_requested"`

  - `BetaComplianceReviewNoticeKindWarning object`

    Anthropic warns the organization. If the notice needs an answer, its `message` explains how to reply.

    - `type: "warning"`

  - `BetaComplianceReviewNoticeKindQuestion object`

    Anthropic asks the organization a question. The notice's `message` explains how to reply.

    - `type: "question"`

  - `BetaComplianceReviewNoticeKindActionTaken object`

    Anthropic took an action, such as a suspension. If the notice needs an answer, its `message` explains how to reply.

    - `type: "action_taken"`

    - `action: BetaComplianceReviewNoticeAction`

      The action that Anthropic took.

      - `BetaComplianceReviewWarningLetterAction object`

        Anthropic emailed the organization a warning.

        - `type: "warning_letter"`

      - `BetaComplianceReviewOrganizationBannedAction object`

        Anthropic suspended the whole organization.

        - `type: "organization_banned"`

      - `BetaComplianceReviewOtherAction object`

        Only the notice's `message` names the action.

        - `type: "other"`
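
The kinds above differ in whether and how an answer is expected. This sketch maps each one to a next step and sends unrecognized kinds to a person instead of failing. It assumes `jq` is installed; the function name, the output wording, and the manual-review fallback are hypothetical.

```bash
# Hypothetical helper: read one notice JSON object on stdin and print a next step.
next_step() {
  local notice kind
  notice=$(cat)
  kind=$(jq -r '.kind.type' <<<"$notice")
  case $kind in
    response_requested)
      echo "respond to cases: $(jq -r '.case_ids | join(",")' <<<"$notice")" ;;
    question)
      echo "reply as the message explains" ;;
    warning)
      echo "check the message for reply instructions" ;;
    action_taken)
      # Only this kind carries a nested `action` object.
      echo "action $(jq -r '.kind.action.type' <<<"$notice"): check the message" ;;
    *)
      # Assumption: unrecognized kinds are routed to manual review.
      echo "unknown kind $kind: review manually" ;;
  esac
}
```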

### Beta Compliance Review Notice Kind Action Taken

- `BetaComplianceReviewNoticeKindActionTaken object`

  Anthropic took an action, such as a suspension. If the notice needs an answer, its `message` explains how to reply.

  - `type: "action_taken"`

  - `action: BetaComplianceReviewNoticeAction`

    The action that Anthropic took.

    - `BetaComplianceReviewWarningLetterAction object`

      Anthropic emailed the organization a warning.

      - `type: "warning_letter"`

    - `BetaComplianceReviewOrganizationBannedAction object`

      Anthropic suspended the whole organization.

      - `type: "organization_banned"`

    - `BetaComplianceReviewOtherAction object`

      Only the notice's `message` names the action.

      - `type: "other"`

### Beta Compliance Review Notice Kind Question

- `BetaComplianceReviewNoticeKindQuestion object`

  Anthropic asks the organization a question. The notice's `message` explains how to reply.

  - `type: "question"`

### Beta Compliance Review Notice Kind Response Requested

- `BetaComplianceReviewNoticeKindResponseRequested object`

  Anthropic asks the organization to respond to the cases in the notice's `case_ids`.

  - `type: "response_requested"`

### Beta Compliance Review Notice Kind Warning

- `BetaComplianceReviewNoticeKindWarning object`

  Anthropic warns the organization. If the notice needs an answer, its `message` explains how to reply.

  - `type: "warning"`

### Beta Compliance Review Other Action

- `BetaComplianceReviewOtherAction object`

  Only the notice's `message` names the action.

  - `type: "other"`