---
title: Organization
url: https://platform.claude.com/docs/en/api/beta/organization
---

# Organization

## Get Current Organization

**GET** `/v1/organizations/me`

Retrieve information about the organization associated with the authenticated API key.

### Headers

- `"anthropic-version": optional string`

  The version of the Claude API you want to use.

  Read more about versioning and our version history [here](https://platform.claude.com/docs/en/api/versioning?sdk=http).

### Returns

- `BetaOrganization object`

  - `type: "organization"`

    Object type.

    For Organizations, this is always `"organization"`.

    default: organization

  - `id: string`

    ID of the Organization.

    format: uuid

  - `name: string`

    Name of the Organization.

### Example

```bash
curl https://api.anthropic.com/v1/organizations/me \
    -H 'anthropic-version: 2026-10-21' \
    -H "Authorization: Bearer $ANTHROPIC_API_KEY"
```

#### Response (200)

```json
{
  "id": "12345678-1234-5678-1234-567812345678",
  "name": "Organization Name",
  "type": "organization"
}
```
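
One use for this endpoint is checking which organization a key belongs to before running administrative calls. The following is a minimal sketch, assuming the response has the shape shown above. The function names `current_org_id` and `require_org` are hypothetical, and the `sed` expression stands in for a real JSON parser.

```bash
# Hypothetical helper: print the organization ID for $ANTHROPIC_API_KEY.
current_org_id() {
  # -f makes curl exit non-zero on an HTTP error status.
  body=$(curl -sSf https://api.anthropic.com/v1/organizations/me \
      -H 'anthropic-version: 2026-10-21' \
      -H "Authorization: Bearer $ANTHROPIC_API_KEY") || return 1
  # Assumption: the body has exactly one "id" field, as in the sample response.
  printf '%s\n' "$body" | sed -n 's/.*"id": *"\([^"]*\)".*/\1/p'
}

# Hypothetical helper: fail unless the key belongs to the organization ID in $1.
require_org() {
  actual=$(current_org_id) || return 1
  if [ "$actual" != "$1" ]; then
    echo "expected organization $1, got $actual" >&2
    return 1
  fi
}
```

A script could call `require_org "$EXPECTED_ORG_ID" || exit 1` (a hypothetical variable) before making changes.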

## Domain types

### Beta Approval Required Error Details

- `BetaApprovalRequiredErrorDetails object`

  - `error_code: "approval_required"`

  - `field: string`

    The request field that needs the approval.

### Beta Human Review Not Available Error Details

- `BetaHumanReviewNotAvailableErrorDetails object`

  - `error_code: "human_review_not_available"`

### Beta Invalid Tag Value Error Details

- `BetaInvalidTagValueErrorDetails object`

  - `error_code: "invalid_tag_value"`

### Beta Legal Attestation Required Error Details

- `BetaLegalAttestationRequiredErrorDetails object`

  - `error_code: "legal_attestation_required"`

### Beta Organization

- `BetaOrganization object`

  - `type: "organization"`

    Object type.

    For Organizations, this is always `"organization"`.

    default: organization

  - `id: string`

    ID of the Organization.

    format: uuid

  - `name: string`

    Name of the Organization.

### Beta Organization Not Eligible Error Details

- `BetaOrganizationNotEligibleErrorDetails object`

  - `error_code: "organization_not_eligible"`

### Beta Organization Role

- `BetaOrganizationRole = "admin" or "billing" or "claude_code_user" or 6 more`

  - `"admin"`

  - `"billing"`

  - `"claude_code_user"`

  - `"developer"`

  - `"managed"`

  - `"membership_admin"`

  - `"owner"`

  - `"primary_owner"`

  - `"user"`

### Beta Report Page Too Large Error Details

- `BetaReportPageTooLargeErrorDetails object`

  - `error_code: "report_page_too_large"`

### Beta Too Many Report Groups Error Details

- `BetaTooManyReportGroupsErrorDetails object`

  - `error_code: "too_many_report_groups"`

## Errors

### approval_required

HTTP status 400

- `error_code: "approval_required"`

  Turning human review off needs Anthropic's approval for the organization, and the organization doesn't have it. Contact Anthropic support to request approval.

  - `details: BetaApprovalRequiredErrorDetails`

    - `error_code: "approval_required"`

    - `field: string`

      The request field that needs the approval.

### human_review_not_available

HTTP status 400

- `error_code: "human_review_not_available"`

  Human review can't be set as requested on this Workspace, so the request changed nothing. The error's `message` says what to do instead.

  - `details: BetaHumanReviewNotAvailableErrorDetails`

    - `error_code: "human_review_not_available"`

### invalid_tag_value

HTTP status 400

- `error_code: "invalid_tag_value"`

  A tag value is invalid. A valid value is a string of 1 to 256 characters that has no leading or trailing whitespace, does not start with `anthropic:` in any letter case, and contains no control, line-break, invisible, or blank-looking characters. A project's tags also accept `null`, which removes that key's value.

  - `details: BetaInvalidTagValueErrorDetails`

    - `error_code: "invalid_tag_value"`
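
Most of these rules can be checked locally before sending a request. The sketch below uses a hypothetical `is_valid_tag_value` function. It does not detect invisible or blank-looking Unicode characters, so a value that passes may still be rejected by the API.

```bash
# Hypothetical pre-check: exit 0 if $1 passes the locally checkable tag rules.
is_valid_tag_value() {
  value=$1
  # Assumption: ${#value} counts characters (bash in a UTF-8 locale);
  # some shells count bytes instead.
  if [ "${#value}" -lt 1 ] || [ "${#value}" -gt 256 ]; then
    return 1
  fi
  case $value in
    [[:space:]]* | *[[:space:]]) return 1 ;;             # leading/trailing whitespace
    [Aa][Nn][Tt][Hh][Rr][Oo][Pp][Ii][Cc]:*) return 1 ;;  # reserved prefix, any case
    *[[:cntrl:]]*) return 1 ;;                           # control characters, newlines
  esac
  return 0
}
```

For example, `is_valid_tag_value 'team-a'` succeeds and `is_valid_tag_value 'Anthropic:team'` fails.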

### legal_attestation_required

HTTP status 400

- `error_code: "legal_attestation_required"`

  The connector cannot be enabled through this API: the organization must accept legal terms each time it enables a connector, and only a signed-in owner can do that. When an owner enables the connector in claude.ai, that action approves the Connector Request.

  - `details: BetaLegalAttestationRequiredErrorDetails`

    - `error_code: "legal_attestation_required"`

### organization_not_eligible

HTTP status 400

- `error_code: "organization_not_eligible"`

  The feature isn't offered to this organization. The error's `message` either names the kind of organization or says to contact your Anthropic account team.

  - `details: BetaOrganizationNotEligibleErrorDetails`

    - `error_code: "organization_not_eligible"`

### report_page_too_large

HTTP status 400

- `error_code: "report_page_too_large"`

  The requested page of the report has more usage than one page can hold. Send a lower `limit` and page through the rest.

  - `details: BetaReportPageTooLargeErrorDetails`

    - `error_code: "report_page_too_large"`
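
One way to handle this error is to retry with a smaller `limit` until the page fits. This is a sketch under stated assumptions: `fetch_report_page` is a hypothetical name, the caller supplies the report URL, and the starting limit of 100 and the halving step are arbitrary choices.

```bash
# Hypothetical helper: fetch one report page, halving `limit` until it fits.
# Usage: fetch_report_page REPORT_URL [STARTING_LIMIT]
fetch_report_page() {
  url=$1
  limit=${2:-100}  # Assumption: 100 is an arbitrary starting point.
  while [ "$limit" -ge 1 ]; do
    # No -f here, so the error body is available for inspection.
    body=$(curl -sS --get "$url" \
        --data-urlencode "limit=$limit" \
        -H 'anthropic-version: 2026-10-21' \
        -H "Authorization: Bearer $ANTHROPIC_API_KEY") || return 1
    case $body in
      *'"report_page_too_large"'*) limit=$((limit / 2)) ;;
      *) printf '%s\n' "$body"; return 0 ;;  # any other body is passed through
    esac
  done
  echo 'page is still too large at limit=1' >&2
  return 1
}
```

Because other error bodies pass through unchanged, the caller still needs to check the result.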

### too_many_report_groups

HTTP status 400

- `error_code: "too_many_report_groups"`

  A day in the report has usage in more groups than the report can return. The error's `message` names the endpoint to use instead.

  - `details: BetaTooManyReportGroupsErrorDetails`

    - `error_code: "too_many_report_groups"`

## Organization › API Keys

### List API Keys

**GET** `/v1/organizations/api_keys`

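List the API keys in your organization. Results are paginated and can be filtered with the query parameters below.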

#### Query parameters

- `after_id: optional string`

  ID of the object to use as a cursor for pagination. When provided, returns the page of results immediately after this object.

- `before_id: optional string`

  ID of the object to use as a cursor for pagination. When provided, returns the page of results immediately before this object.

- `created_by_user_id: optional string`

  Filter by the ID of the User who created the object.

- `"key_types[]": optional array of BetaAPIKeyType`

  Filter by type of API key. Admin API keys are listed only if you request them by including `"legacy_admin"`.

  - `"legacy_admin"`

  - `"legacy_workspace"`

  - `"service_account"`

  - `"user"`

- `limit: optional number`

  Number of items to return per page.

  Defaults to `20`. Ranges from `1` to `1000`.

  default: 20, minimum: 1, maximum: 1000

- `"principal_ids[]": optional array of string`

  Filter by the ID of the user or service account that the API key acts as.
  An empty value matches API keys that act as neither (keys with no `principal`).

- `status: optional "active" or "archived" or "expired" or "inactive"`

  Filter by API key status.

  - `"active"`

  - `"archived"`

  - `"expired"`

  - `"inactive"`

- `workspace_id: optional string`

  Filter by Workspace ID.
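
The array filters (`key_types[]`, `principal_ids[]`) are the least obvious to encode. A minimal sketch, assuming each array element is sent as a repeated query parameter; the function names are hypothetical.

```bash
# Hypothetical helper: GET the list endpoint, forwarding extra curl arguments.
# --get sends the --data-urlencode pairs as a query string.
list_api_keys() {
  curl -sS --get --globoff https://api.anthropic.com/v1/organizations/api_keys \
      -H 'anthropic-version: 2026-10-21' \
      -H "Authorization: Bearer $ANTHROPIC_API_KEY" \
      "$@"
}

# Active legacy keys, including Admin API keys, which must be requested explicitly.
# Assumption: array values are sent as repeated "name[]=value" pairs.
list_active_legacy_keys() {
  list_api_keys \
      --data-urlencode 'key_types[]=legacy_admin' \
      --data-urlencode 'key_types[]=legacy_workspace' \
      --data-urlencode 'status=active'
}

# Keys that act as the principal in $1; pass '' to match keys that act as neither.
list_keys_for_principal() {
  list_api_keys --data-urlencode "principal_ids[]=$1"
}
```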

#### Headers

- `"anthropic-version": optional string`

  The version of the Claude API you want to use.

  Read more about versioning and our version history [here](https://platform.claude.com/docs/en/api/versioning?sdk=http).

#### Returns

- `data: array of BetaAPIKey`

  - `type: "api_key"`

    Object type.

    For API Keys, this is always `"api_key"`.

    default: api_key

  - `id: string`

    ID of the API key.

  - `created_at: string`

    RFC 3339 datetime string indicating when the API Key was created.

    format: date-time

  - `created_by: BetaAPIKeyCreatedBy or null`

    The ID and type of the actor that created the API key, or `null` when the
    creator is not recorded (legacy, workload-identity-federated, or
    system-created keys).

    - `type: "service_account" or "user"`

      Type of the actor that created the object.

      - `"service_account"`

      - `"user"`

    - `id: string`

      ID of the actor that created the object.

  - `expires_at: string or null`

    RFC 3339 datetime string indicating when the API Key expires, or `null` if it never expires.

    format: date-time

  - `key_type: BetaAPIKeyType`

    Type of the API key.

    - `"user"` or `"service_account"`: acts as the user or service account in `principal`.
    - `"legacy_workspace"`: has a Workspace and no `principal`.
    - `"legacy_admin"`: an Admin API key, which has no Workspace and no `principal`.

    No type will ever need additional fields, because `principal` and `scope` hold the type-specific data.

    - `"legacy_admin"`

    - `"legacy_workspace"`

    - `"service_account"`

    - `"user"`

  - `name: string`

    Name of the API key.

  - `partial_key_hint: string or null`

    Partially redacted hint for the API key.

  - `principal: BetaAPIKeyUserActor or BetaAPIKeyServiceAccountActor or null`

    The principal the API key acts as (a User or a Service Account), or `null` if the API key is not bound to a principal.

    - `BetaAPIKeyUserActor object`

      - `type: "user_actor"`

        Principal type. Always `"user_actor"` for a User.

        default: user_actor

      - `user_id: string`

        ID of the User the API key acts as.

    - `BetaAPIKeyServiceAccountActor object`

      - `type: "service_account_actor"`

        Principal type. Always `"service_account_actor"` for a Service Account.

        default: service_account_actor

      - `service_account_id: string`

        ID of the Service Account the API key acts as.

  - `scope: BetaAPIKeyOrganizationScope or BetaAPIKeyWorkspaceScope`

    Where the API key belongs: its Workspace (`{"type": "workspace", "workspace_id": "wrkspc_..."}`, with the Workspace's real ID even when it is the organization's default Workspace), or the organization (`{"type": "organization"}`) for an Admin API key or a principal-bound API key that has no Workspace.

    - `BetaAPIKeyOrganizationScope object`

      - `type: "organization"`

        Scope type. Always `"organization"`: the API key has no Workspace. Only a principal-bound API key or an Admin API key can have this scope.

        default: organization

    - `BetaAPIKeyWorkspaceScope object`

      - `type: "workspace"`

        Scope type. Always `"workspace"`: the API key belongs to one Workspace.

        default: workspace

      - `workspace_id: string`

        ID of the Workspace the API key belongs to, including when it is the organization's default Workspace.

  - `status: "active" or "archived" or "expired" or "inactive"`

    Status of the API key.

    - `"active"`

    - `"archived"`

    - `"expired"`

    - `"inactive"`

- `first_id: string or null`

  First ID in the `data` list. Can be used as the `before_id` for the previous page.

- `has_more: boolean`

  Indicates whether there are more results in the requested page direction.

- `last_id: string or null`

  Last ID in the `data` list. Can be used as the `after_id` for the next page.

#### Example

```bash
curl https://api.anthropic.com/v1/organizations/api_keys \
    -H 'anthropic-version: 2026-10-21' \
    -H "Authorization: Bearer $ANTHROPIC_API_KEY"
```

##### Response (200)

```json
{
  "data": [
    {
      "id": "apikey_01BcDeFgHjKmNpQrStUvWxYz",
      "created_at": "2024-10-30T23:58:27.427722Z",
      "created_by": {
        "id": "user_01WxYzAbCdEfGhJkMnPqRsTu",
        "type": "user"
      },
      "expires_at": "2024-10-30T23:58:27.427722Z",
      "key_type": "user",
      "name": "Developer Key",
      "partial_key_hint": "sk-ant-api03-R2D...igAA",
      "principal": {
        "type": "user_actor",
        "user_id": "user_01WxYzAbCdEfGhJkMnPqRsTu"
      },
      "scope": {
        "type": "workspace",
        "workspace_id": "wrkspc_01AbCdEfGhJkLmNpQrStUvWx"
      },
      "status": "active",
      "type": "api_key"
    }
  ],
  "first_id": "first_id",
  "has_more": true,
  "last_id": "last_id"
}
```
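
To walk the full list, pass each page's `last_id` as the next request's `after_id` until `has_more` is `false`. The loop below is a sketch: `list_all_api_key_ids` is a hypothetical name, and it assumes key IDs start with `apikey_` (as in the sample response) and need no URL encoding.

```bash
# Hypothetical helper: print every listed API key ID, one per line.
list_all_api_key_ids() {
  after=''
  while :; do
    # after_id is added only once a cursor exists; 1000 is the documented maximum.
    page=$(curl -sSf \
        "https://api.anthropic.com/v1/organizations/api_keys?limit=1000${after:+&after_id=$after}" \
        -H 'anthropic-version: 2026-10-21' \
        -H "Authorization: Bearer $ANTHROPIC_API_KEY") || return 1

    # Assumption: key IDs use the "apikey_" prefix, which skips created_by IDs.
    printf '%s\n' "$page" | grep -o '"id": *"apikey_[^"]*"' |
      sed 's/.*"\(apikey_[^"]*\)"/\1/'

    # Stop when there are no more results or no cursor to continue from.
    printf '%s\n' "$page" | grep -q '"has_more": *true' || break
    after=$(printf '%s\n' "$page" | sed -n 's/.*"last_id": *"\([^"]*\)".*/\1/p')
    [ -n "$after" ] || break
  done
}
```

Paging backward would mirror this loop, using `first_id` as `before_id`.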

### Retrieve API Key (Admin API)

**GET** `/v1/organizations/api_keys/{api_key_id}`

Retrieve information about a single API key in your organization, looked up by its ID. This Admin API endpoint requires an Admin API key, is intended for programmatic key management, and never returns the key's secret value. To view or create your own API keys, go to [API keys](https://platform.claude.com/keys/api-keys) in the Claude Console.

#### Path parameters

- `api_key_id: string`

  ID of the API key.

#### Headers

- `"anthropic-version": optional string`

  The version of the Claude API you want to use.

  Read more about versioning and our version history [here](https://platform.claude.com/docs/en/api/versioning?sdk=http).

#### Returns

- `BetaAPIKey object`

  - `type: "api_key"`

    Object type.

    For API Keys, this is always `"api_key"`.

    default: api_key

  - `id: string`

    ID of the API key.

  - `created_at: string`

    RFC 3339 datetime string indicating when the API Key was created.

    format: date-time

  - `created_by: BetaAPIKeyCreatedBy or null`

    The ID and type of the actor that created the API key, or `null` when the
    creator is not recorded (legacy, workload-identity-federated, or
    system-created keys).

    - `type: "service_account" or "user"`

      Type of the actor that created the object.

      - `"service_account"`

      - `"user"`

    - `id: string`

      ID of the actor that created the object.

  - `expires_at: string or null`

    RFC 3339 datetime string indicating when the API Key expires, or `null` if it never expires.

    format: date-time

  - `key_type: BetaAPIKeyType`

    Type of the API key.

    - `"user"` or `"service_account"`: acts as the user or service account in `principal`.
    - `"legacy_workspace"`: has a Workspace and no `principal`.
    - `"legacy_admin"`: an Admin API key, which has no Workspace and no `principal`.

    No type will ever need additional fields, because `principal` and `scope` hold the type-specific data.

    - `"legacy_admin"`

    - `"legacy_workspace"`

    - `"service_account"`

    - `"user"`

  - `name: string`

    Name of the API key.

  - `partial_key_hint: string or null`

    Partially redacted hint for the API key.

  - `principal: BetaAPIKeyUserActor or BetaAPIKeyServiceAccountActor or null`

    The principal the API key acts as (a User or a Service Account), or `null` if the API key is not bound to a principal.

    - `BetaAPIKeyUserActor object`

      - `type: "user_actor"`

        Principal type. Always `"user_actor"` for a User.

        default: user_actor

      - `user_id: string`

        ID of the User the API key acts as.

    - `BetaAPIKeyServiceAccountActor object`

      - `type: "service_account_actor"`

        Principal type. Always `"service_account_actor"` for a Service Account.

        default: service_account_actor

      - `service_account_id: string`

        ID of the Service Account the API key acts as.

  - `scope: BetaAPIKeyOrganizationScope or BetaAPIKeyWorkspaceScope`

    Where the API key belongs: its Workspace (`{"type": "workspace", "workspace_id": "wrkspc_..."}`, with the Workspace's real ID even when it is the organization's default Workspace), or the organization (`{"type": "organization"}`) for an Admin API key or a principal-bound API key that has no Workspace.

    - `BetaAPIKeyOrganizationScope object`

      - `type: "organization"`

        Scope type. Always `"organization"`: the API key has no Workspace. Only a principal-bound API key or an Admin API key can have this scope.

        default: organization

    - `BetaAPIKeyWorkspaceScope object`

      - `type: "workspace"`

        Scope type. Always `"workspace"`: the API key belongs to one Workspace.

        default: workspace

      - `workspace_id: string`

        ID of the Workspace the API key belongs to, including when it is the organization's default Workspace.

  - `status: "active" or "archived" or "expired" or "inactive"`

    Status of the API key.

    - `"active"`

    - `"archived"`

    - `"expired"`

    - `"inactive"`

#### Example

```bash
curl "https://api.anthropic.com/v1/organizations/api_keys/$API_KEY_ID" \
    -H 'anthropic-version: 2026-10-21' \
    -H "Authorization: Bearer $ANTHROPIC_API_KEY"
```

##### Response (200)

```json
{
  "id": "apikey_01BcDeFgHjKmNpQrStUvWxYz",
  "created_at": "2024-10-30T23:58:27.427722Z",
  "created_by": {
    "id": "user_01WxYzAbCdEfGhJkMnPqRsTu",
    "type": "user"
  },
  "expires_at": "2024-10-30T23:58:27.427722Z",
  "key_type": "user",
  "name": "Developer Key",
  "partial_key_hint": "sk-ant-api03-R2D...igAA",
  "principal": {
    "type": "user_actor",
    "user_id": "user_01WxYzAbCdEfGhJkMnPqRsTu"
  },
  "scope": {
    "type": "workspace",
    "workspace_id": "wrkspc_01AbCdEfGhJkLmNpQrStUvWx"
  },
  "status": "active",
  "type": "api_key"
}
```
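
Together, `key_type`, `principal`, and `scope` say who a key acts as and where it belongs. The sketch below summarizes them in one line. It assumes `$ANTHROPIC_API_KEY` holds an Admin API key; `json_str` and `describe_api_key` are hypothetical names, and `json_str` is a simplified stand-in for a JSON parser.

```bash
# Hypothetical helper: print the string value of field $1 from JSON on stdin.
# Assumption: the field name is unique in the body and its value has no escaped quotes.
json_str() {
  sed -n "s/.*\"$1\": *\"\([^\"]*\)\".*/\1/p" | head -n 1
}

# Hypothetical helper: summarize the API key whose ID is $1.
describe_api_key() {
  key=$(curl -sSf "https://api.anthropic.com/v1/organizations/api_keys/$1" \
      -H 'anthropic-version: 2026-10-21' \
      -H "Authorization: Bearer $ANTHROPIC_API_KEY") || return 1
  key_type=$(printf '%s\n' "$key" | json_str key_type)
  case $key_type in
    user)            principal=$(printf '%s\n' "$key" | json_str user_id) ;;
    service_account) principal=$(printf '%s\n' "$key" | json_str service_account_id) ;;
    *)               principal=none ;;  # legacy types have no principal
  esac
  # workspace_id is present only for Workspace scope.
  workspace=$(printf '%s\n' "$key" | json_str workspace_id)
  printf 'type=%s principal=%s scope=%s\n' \
      "$key_type" "$principal" "${workspace:-organization}"
}
```

For the sample response above, this prints `type=user principal=user_01WxYzAbCdEfGhJkMnPqRsTu scope=wrkspc_01AbCdEfGhJkLmNpQrStUvWx`.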

### Update API Key

**POST** `/v1/organizations/api_keys/{api_key_id}`

Update the name or status of an API key.

#### Path parameters

- `api_key_id: string`

  ID of the API key.

#### Headers

- `"anthropic-version": optional string`

  The version of the Claude API you want to use.

  Read more about versioning and our version history [here](https://platform.claude.com/docs/en/api/versioning?sdk=http).

#### Body parameters

- `name: optional string or null`

  Name of the API key.

  minLength: 1, maxLength: 500

- `status: optional "active" or "archived" or "inactive" or null`

  Status of the API key.

  - `"active"`

  - `"archived"`

  - `"inactive"`
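
Both body parameters are optional, so a request can carry just one of them. A minimal sketch that checks the documented constraints before sending; the function names are hypothetical.

```bash
# Hypothetical helper: POST the JSON body in $2 to the API key whose ID is $1.
update_api_key() {
  curl -sS "https://api.anthropic.com/v1/organizations/api_keys/$1" \
      -H 'Content-Type: application/json' \
      -H 'anthropic-version: 2026-10-21' \
      -H "Authorization: Bearer $ANTHROPIC_API_KEY" \
      -d "$2"
}

# Rename key $1 to $2. Assumption: the name has no control characters.
rename_api_key() {
  if [ "${#2}" -lt 1 ] || [ "${#2}" -gt 500 ]; then
    echo 'name must be 1 to 500 characters' >&2
    return 1
  fi
  # Escape backslashes and double quotes for the JSON string.
  escaped=$(printf '%s' "$2" | sed 's/[\\"]/\\&/g')
  update_api_key "$1" "{\"name\": \"$escaped\"}"
}

# Set the status of key $1 to $2. "expired" is not an accepted value.
set_api_key_status() {
  case $2 in
    active | archived | inactive) update_api_key "$1" "{\"status\": \"$2\"}" ;;
    *) echo "unsupported status: $2" >&2; return 1 ;;
  esac
}
```

An archived key can't be turned back on with Enable API Key, so `inactive` is likely the safer choice for a temporary change.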

#### Returns

- `BetaAPIKey object`

  - `type: "api_key"`

    Object type.

    For API Keys, this is always `"api_key"`.

    default: api_key

  - `id: string`

    ID of the API key.

  - `created_at: string`

    RFC 3339 datetime string indicating when the API Key was created.

    format: date-time

  - `created_by: BetaAPIKeyCreatedBy or null`

    The ID and type of the actor that created the API key, or `null` when the
    creator is not recorded (legacy, workload-identity-federated, or
    system-created keys).

    - `type: "service_account" or "user"`

      Type of the actor that created the object.

      - `"service_account"`

      - `"user"`

    - `id: string`

      ID of the actor that created the object.

  - `expires_at: string or null`

    RFC 3339 datetime string indicating when the API Key expires, or `null` if it never expires.

    format: date-time

  - `key_type: BetaAPIKeyType`

    Type of the API key.

    - `"user"` or `"service_account"`: acts as the user or service account in `principal`.
    - `"legacy_workspace"`: has a Workspace and no `principal`.
    - `"legacy_admin"`: an Admin API key, which has no Workspace and no `principal`.

    No type will ever need additional fields, because `principal` and `scope` hold the type-specific data.

    - `"legacy_admin"`

    - `"legacy_workspace"`

    - `"service_account"`

    - `"user"`

  - `name: string`

    Name of the API key.

  - `partial_key_hint: string or null`

    Partially redacted hint for the API key.

  - `principal: BetaAPIKeyUserActor or BetaAPIKeyServiceAccountActor or null`

    The principal the API key acts as (a User or a Service Account), or `null` if the API key is not bound to a principal.

    - `BetaAPIKeyUserActor object`

      - `type: "user_actor"`

        Principal type. Always `"user_actor"` for a User.

        default: user_actor

      - `user_id: string`

        ID of the User the API key acts as.

    - `BetaAPIKeyServiceAccountActor object`

      - `type: "service_account_actor"`

        Principal type. Always `"service_account_actor"` for a Service Account.

        default: service_account_actor

      - `service_account_id: string`

        ID of the Service Account the API key acts as.

  - `scope: BetaAPIKeyOrganizationScope or BetaAPIKeyWorkspaceScope`

    Where the API key belongs: its Workspace (`{"type": "workspace", "workspace_id": "wrkspc_..."}`, with the Workspace's real ID even when it is the organization's default Workspace), or the organization (`{"type": "organization"}`) for an Admin API key or a principal-bound API key that has no Workspace.

    - `BetaAPIKeyOrganizationScope object`

      - `type: "organization"`

        Scope type. Always `"organization"`: the API key has no Workspace. Only a principal-bound API key or an Admin API key can have this scope.

        default: organization

    - `BetaAPIKeyWorkspaceScope object`

      - `type: "workspace"`

        Scope type. Always `"workspace"`: the API key belongs to one Workspace.

        default: workspace

      - `workspace_id: string`

        ID of the Workspace the API key belongs to, including when it is the organization's default Workspace.

  - `status: "active" or "archived" or "expired" or "inactive"`

    Status of the API key.

    - `"active"`

    - `"archived"`

    - `"expired"`

    - `"inactive"`

#### Errors

Any method can also return the general [HTTP errors](https://platform.claude.com/docs/en/api/errors?sdk=http).

Each code below is the value of `error.details.error_code` in the response body.

- `org_api_key_limit_exceeded` (HTTP status 400)

  The organization has reached its limit of active API keys.

- `workspace_api_key_limit_exceeded` (HTTP status 400)

  The Workspace has reached its limit of active API keys.

- `api_key_requester_unconfirmed` (HTTP status 403)

  The API could not confirm that this request came from your organization, so it refused a change to an API key.

  - If you were updating an API key, the key did not change.
  - If you were archiving a service account, it is archived, but some of its API keys are not.
  - If you were removing a user, they are still a member, but they may be signed out and some of their API keys may be turned off.

  It is safe to send the same request again. If the error continues, contact Anthropic support and give them the `request_id` from this response.

- `sandbox_egress_restricted` (HTTP status 403)

  The request came from a Claude sandbox with restricted network access, and such sandboxes are not allowed to make this request. Send it from outside the sandbox, or from a sandbox with unrestricted network access.
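
Because `api_key_requester_unconfirmed` is safe to retry, a client can resend the same request a few times before escalating. This is a sketch: `update_with_retry` is a hypothetical name, the three attempts and linear backoff are arbitrary choices, and it assumes `request_id` appears in the error body.

```bash
# Hypothetical helper: POST body $2 to key $1, retrying on the unconfirmed error.
update_with_retry() {
  attempt=1
  while :; do
    # No -f here, so the error body is available for inspection.
    body=$(curl -sS "https://api.anthropic.com/v1/organizations/api_keys/$1" \
        -H 'Content-Type: application/json' \
        -H 'anthropic-version: 2026-10-21' \
        -H "Authorization: Bearer $ANTHROPIC_API_KEY" \
        -d "$2") || return 1
    case $body in
      *'"api_key_requester_unconfirmed"'*) ;;  # retryable; handled below
      *) printf '%s\n' "$body"; return 0 ;;    # any other body is passed through
    esac
    if [ "$attempt" -ge 3 ]; then  # Assumption: three attempts in total.
      # Assumption: request_id is a string field in the error body.
      request_id=$(printf '%s\n' "$body" |
        sed -n 's/.*"request_id": *"\([^"]*\)".*/\1/p')
      echo "still unconfirmed; give support request_id=$request_id" >&2
      return 1
    fi
    sleep "$attempt"  # waits 1s, then 2s
    attempt=$((attempt + 1))
  done
}
```

The other codes in this list call for a change on your side, such as freeing up active keys or sending the request from outside the sandbox, so the sketch does not retry them.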

#### Example

```bash
curl "https://api.anthropic.com/v1/organizations/api_keys/$API_KEY_ID" \
    -H 'Content-Type: application/json' \
    -H 'anthropic-version: 2026-10-21' \
    -H "Authorization: Bearer $ANTHROPIC_API_KEY" \
    -d '{}'
```

##### Response (200)

```json
{
  "id": "apikey_01BcDeFgHjKmNpQrStUvWxYz",
  "created_at": "2024-10-30T23:58:27.427722Z",
  "created_by": {
    "id": "user_01WxYzAbCdEfGhJkMnPqRsTu",
    "type": "user"
  },
  "expires_at": "2024-10-30T23:58:27.427722Z",
  "key_type": "user",
  "name": "Developer Key",
  "partial_key_hint": "sk-ant-api03-R2D...igAA",
  "principal": {
    "type": "user_actor",
    "user_id": "user_01WxYzAbCdEfGhJkMnPqRsTu"
  },
  "scope": {
    "type": "workspace",
    "workspace_id": "wrkspc_01AbCdEfGhJkLmNpQrStUvWx"
  },
  "status": "active",
  "type": "api_key"
}
```

### Enable API Key

**POST** `/v1/organizations/api_keys/{api_key_id}/enable`

Turn a disabled API key back on.

Its `status` becomes `active`. An archived or expired API key can't be turned back
on, and a disabled Admin API key can be turned back on only in the Console.

#### Path parameters

- `api_key_id: string`

  ID of the API key.

#### Headers

- `"anthropic-version": optional string`

  The version of the Claude API you want to use.

  Read more about versioning and our version history [here](https://platform.claude.com/docs/en/api/versioning?sdk=http).

#### Returns

- `BetaAPIKey object`

  - `type: "api_key"`

    Object type.

    For API Keys, this is always `"api_key"`.

    default: api_key

  - `id: string`

    ID of the API key.

  - `created_at: string`

    RFC 3339 datetime string indicating when the API Key was created.

    format: date-time

  - `created_by: BetaAPIKeyCreatedBy or null`

    The ID and type of the actor that created the API key, or `null` when the
    creator is not recorded (legacy, workload-identity-federated, or
    system-created keys).

    - `type: "service_account" or "user"`

      Type of the actor that created the object.

      - `"service_account"`

      - `"user"`

    - `id: string`

      ID of the actor that created the object.

  - `expires_at: string or null`

    RFC 3339 datetime string indicating when the API Key expires, or `null` if it never expires.

    format: date-time

  - `key_type: BetaAPIKeyType`

    Type of the API key.

    - `"user"` or `"service_account"`: acts as the user or service account in `principal`.
    - `"legacy_workspace"`: has a Workspace and no `principal`.
    - `"legacy_admin"`: an Admin API key, which has no Workspace and no `principal`.

    No type will ever need additional fields, because `principal` and `scope` hold the type-specific data.

    - `"legacy_admin"`

    - `"legacy_workspace"`

    - `"service_account"`

    - `"user"`

  - `name: string`

    Name of the API key.

  - `partial_key_hint: string or null`

    Partially redacted hint for the API key.

  - `principal: BetaAPIKeyUserActor or BetaAPIKeyServiceAccountActor or null`

    The principal the API key acts as (a User or a Service Account), or `null` if the API key is not bound to a principal.

    - `BetaAPIKeyUserActor object`

      - `type: "user_actor"`

        Principal type. Always `"user_actor"` for a User.

        default: user_actor

      - `user_id: string`

        ID of the User the API key acts as.

    - `BetaAPIKeyServiceAccountActor object`

      - `type: "service_account_actor"`

        Principal type. Always `"service_account_actor"` for a Service Account.

        default: service_account_actor

      - `service_account_id: string`

        ID of the Service Account the API key acts as.

  - `scope: BetaAPIKeyOrganizationScope or BetaAPIKeyWorkspaceScope`

    Where the API key belongs: its Workspace (`{"type": "workspace", "workspace_id": "wrkspc_..."}`, with the Workspace's real ID even when it is the organization's default Workspace), or the organization (`{"type": "organization"}`) for an Admin API key or a principal-bound API key that has no Workspace.

    - `BetaAPIKeyOrganizationScope object`

      - `type: "organization"`

        Scope type. Always `"organization"`: the API key has no Workspace. Only a principal-bound API key or an Admin API key can have this scope.

        default: organization

    - `BetaAPIKeyWorkspaceScope object`

      - `type: "workspace"`

        Scope type. Always `"workspace"`: the API key belongs to one Workspace.

        default: workspace

      - `workspace_id: string`

        ID of the Workspace the API key belongs to, including when it is the organization's default Workspace.

  - `status: "active" or "archived" or "expired" or "inactive"`

    Status of the API key.

    - `"active"`

    - `"archived"`

    - `"expired"`

    - `"inactive"`

#### Errors

Any method can also return the general [HTTP errors](https://platform.claude.com/docs/en/api/errors?sdk=http).

Each code below is the value of `error.details.error_code` in the response body.

- `org_api_key_limit_exceeded` (HTTP status 400)

  The organization has reached its limit of active API keys.

- `workspace_api_key_limit_exceeded` (HTTP status 400)

  The Workspace has reached its limit of active API keys.

- `api_key_requester_unconfirmed` (HTTP status 403)

  The API could not confirm that this request came from your organization, so it refused a change to an API key.

  - If you were updating an API key, the key did not change.
  - If you were archiving a service account, it is archived, but some of its API keys are not.
  - If you were removing a user, they are still a member, but they may be signed out and some of their API keys may be turned off.

  It is safe to send the same request again. If the error continues, contact Anthropic support and give them the `request_id` from this response.

- `sandbox_egress_restricted` (HTTP status 403)

  The request came from a Claude sandbox with restricted network access, and such sandboxes are not allowed to make this request. Send it from outside the sandbox, or from a sandbox with unrestricted network access.

#### Example

```bash
curl "https://api.anthropic.com/v1/organizations/api_keys/$API_KEY_ID/enable" \
    -X POST \
    -H 'Content-Length: 0' \
    -H 'anthropic-version: 2026-10-21' \
    -H "Authorization: Bearer $ANTHROPIC_API_KEY"
```

##### Response (200)

```json
{
  "id": "apikey_01BcDeFgHjKmNpQrStUvWxYz",
  "created_at": "2024-10-30T23:58:27.427722Z",
  "created_by": {
    "id": "user_01WxYzAbCdEfGhJkMnPqRsTu",
    "type": "user"
  },
  "expires_at": "2024-10-30T23:58:27.427722Z",
  "key_type": "user",
  "name": "Developer Key",
  "partial_key_hint": "sk-ant-api03-R2D...igAA",
  "principal": {
    "type": "user_actor",
    "user_id": "user_01WxYzAbCdEfGhJkMnPqRsTu"
  },
  "scope": {
    "type": "workspace",
    "workspace_id": "wrkspc_01AbCdEfGhJkLmNpQrStUvWx"
  },
  "status": "active",
  "type": "api_key"
}
```

### Disable API Key

**POST** `/v1/organizations/api_keys/{api_key_id}/disable`

Turn an API key off until it's enabled again.

Its `status` becomes `inactive`, and requests that use it are refused.
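
The response includes the key's `status`, so a script can confirm the change took effect. A minimal sketch, using a hypothetical `disable_api_key` function and a simplified `sed` match in place of a JSON parser:

```bash
# Hypothetical helper: disable key $1 and confirm its status is now "inactive".
disable_api_key() {
  body=$(curl -sS "https://api.anthropic.com/v1/organizations/api_keys/$1/disable" \
      -X POST \
      -H 'Content-Length: 0' \
      -H 'anthropic-version: 2026-10-21' \
      -H "Authorization: Bearer $ANTHROPIC_API_KEY") || return 1
  # Assumption: "status" appears once in a successful response body.
  key_status=$(printf '%s\n' "$body" | sed -n 's/.*"status": *"\([^"]*\)".*/\1/p')
  if [ "$key_status" = inactive ]; then
    echo "disabled $1"
  else
    # Print the raw body so any error details are visible.
    printf '%s\n' "$body" >&2
    return 1
  fi
}
```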

#### Path parameters

- `api_key_id: string`

  ID of the API key.

#### Headers

- `"anthropic-version": optional string`

  The version of the Claude API you want to use.

  Read more about versioning and our version history [here](https://platform.claude.com/docs/en/api/versioning?sdk=http).

#### Returns

- `BetaAPIKey object`

  - `type: "api_key"`

    Object type.

    For API Keys, this is always `"api_key"`.

    default: api_key

  - `id: string`

    ID of the API key.

  - `created_at: string`

    RFC 3339 datetime string indicating when the API Key was created.

    format: date-time

  - `created_by: BetaAPIKeyCreatedBy or null`

    The ID and type of the actor that created the API key, or `null` when the
    creator is not recorded (legacy, workload-identity-federated, or
    system-created keys).

    - `type: "service_account" or "user"`

      Type of the actor that created the object.

      - `"service_account"`

      - `"user"`

    - `id: string`

      ID of the actor that created the object.

  - `expires_at: string or null`

    RFC 3339 datetime string indicating when the API Key expires, or `null` if it never expires.

    format: date-time

  - `key_type: BetaAPIKeyType`

    Type of the API key.

    - `"user"` or `"service_account"`: acts as the user or service account in `principal`.
    - `"legacy_workspace"`: has a Workspace and no `principal`.
    - `"legacy_admin"`: an Admin API key, which has no Workspace and no `principal`.

    No type will ever need additional fields, because `principal` and `scope` hold the type-specific data.

    - `"legacy_admin"`

    - `"legacy_workspace"`

    - `"service_account"`

    - `"user"`

  - `name: string`

    Name of the API key.

  - `partial_key_hint: string or null`

    Partially redacted hint for the API key.

  - `principal: BetaAPIKeyUserActor or BetaAPIKeyServiceAccountActor or null`

    The principal the API key acts as (a User or a Service Account), or `null` if the API key is not bound to a principal.

    - `BetaAPIKeyUserActor object`

      - `type: "user_actor"`

        Principal type. Always `"user_actor"` for a User.

        default: user_actor

      - `user_id: string`

        ID of the User the API key acts as.

    - `BetaAPIKeyServiceAccountActor object`

      - `type: "service_account_actor"`

        Principal type. Always `"service_account_actor"` for a Service Account.

        default: service_account_actor

      - `service_account_id: string`

        ID of the Service Account the API key acts as.

  - `scope: BetaAPIKeyOrganizationScope or BetaAPIKeyWorkspaceScope`

    Where the API key belongs: its Workspace (`{"type": "workspace", "workspace_id": "wrkspc_..."}`, with the Workspace's real ID even when it is the organization's default Workspace), or the organization (`{"type": "organization"}`) for an Admin API key or a principal-bound API key that has no Workspace.

    - `BetaAPIKeyOrganizationScope object`

      - `type: "organization"`

        Scope type. Always `"organization"`: the API key has no Workspace. Only a principal-bound API key or an Admin API key can have this scope.

        default: organization

    - `BetaAPIKeyWorkspaceScope object`

      - `type: "workspace"`

        Scope type. Always `"workspace"`: the API key belongs to one Workspace.

        default: workspace

      - `workspace_id: string`

        ID of the Workspace the API key belongs to, including when it is the organization's default Workspace.

  - `status: "active" or "archived" or "expired" or "inactive"`

    Status of the API key.

    - `"active"`

    - `"archived"`

    - `"expired"`

    - `"inactive"`
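
The descriptions of `key_type`, `principal`, and `scope` together imply a small set of valid combinations. A minimal sketch of those combinations follows; `key_shape_ok` is a hypothetical helper, and passing the word `null` for a missing principal is a convention assumed here.

```bash
# Hypothetical helper: key_shape_ok KEY_TYPE PRINCIPAL_TYPE SCOPE_TYPE
# Succeeds when the three values match the field descriptions.
# Assumption: the literal word "null" stands for `principal: null`.
key_shape_ok() {
  case "$1:$2:$3" in
    # Principal-bound keys may have a Workspace or belong to the organization.
    user:user_actor:workspace | user:user_actor:organization)
      return 0 ;;
    service_account:service_account_actor:workspace | service_account:service_account_actor:organization)
      return 0 ;;
    # Legacy Workspace keys have a Workspace and no principal.
    legacy_workspace:null:workspace)
      return 0 ;;
    # Admin keys have neither a Workspace nor a principal.
    legacy_admin:null:organization)
      return 0 ;;
    *)
      return 1 ;;
  esac
}
```

For example, `key_shape_ok user user_actor workspace` succeeds, while `key_shape_ok legacy_admin null workspace` fails.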

#### Errors

Any method can also return the general [HTTP errors](https://platform.claude.com/docs/en/api/errors?sdk=http).

Each code below is the value of `error.details.error_code` in the response body.

- `api_key_requester_unconfirmed` (HTTP status 403)

  The API could not confirm that this request came from your organization, so it refused a change to an API key.

  - If you were updating an API key, the key did not change.
  - If you were archiving a service account, it is archived, but some of its API keys are not.
  - If you were removing a user, they are still a member, but they may be signed out and some of their API keys may be turned off.

  It is safe to send the same request again. If the error continues, contact Anthropic support and give them the `request_id` from this response.

- `sandbox_egress_restricted` (HTTP status 403)

  The request came from a Claude sandbox with restricted network access, and such a sandbox is not allowed to make this request. Send it from outside the sandbox, or from a sandbox with unrestricted network access.
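
Both codes arrive with HTTP status 403, so a client has to read `error_code` to tell a retryable refusal from one that needs a different network. One possible sketch follows; `json_string` and `next_step` are hypothetical names, and the `sed` extraction assumes simple string values with no escaped quotes (a real JSON parser is more robust).

```bash
# Hypothetical helper: print the first string value of field $1 from JSON on stdin.
# Assumption: the value contains no escaped quotes.
json_string() {
  sed -n "s/.*\"$1\": *\"\([^\"]*\)\".*/\1/p" | head -n 1
}

# Hypothetical helper: next_step ERROR_BODY prints a suggested action.
next_step() {
  code=$(printf '%s\n' "$1" | json_string error_code)
  case "$code" in
    api_key_requester_unconfirmed)
      # Safe to resend; keep the request_id in case support is needed.
      request_id=$(printf '%s\n' "$1" | json_string request_id)
      echo "retry (request_id: $request_id)" ;;
    sandbox_egress_restricted)
      # Resending from the same restricted sandbox would fail again.
      echo "resend from an unrestricted network" ;;
    *)
      echo "check the general HTTP errors" ;;
  esac
}
```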

#### Example

```bash
curl https://api.anthropic.com/v1/organizations/api_keys/$API_KEY_ID/disable \
    -X POST \
    -H 'Content-Length: 0' \
    -H 'anthropic-version: 2026-10-21' \
    -H "Authorization: Bearer $ANTHROPIC_API_KEY"
```

##### Response (200)

```json
{
  "id": "apikey_01BcDeFgHjKmNpQrStUvWxYz",
  "created_at": "2024-10-30T23:58:27.427722Z",
  "created_by": {
    "id": "user_01WxYzAbCdEfGhJkMnPqRsTu",
    "type": "user"
  },
  "expires_at": "2024-10-30T23:58:27.427722Z",
  "key_type": "user",
  "name": "Developer Key",
  "partial_key_hint": "sk-ant-api03-R2D...igAA",
  "principal": {
    "type": "user_actor",
    "user_id": "user_01WxYzAbCdEfGhJkMnPqRsTu"
  },
  "scope": {
    "type": "workspace",
    "workspace_id": "wrkspc_01AbCdEfGhJkLmNpQrStUvWx"
  },
  "status": "active",
  "type": "api_key"
}
```

### Revoke API Key

**POST** `/v1/organizations/api_keys/{api_key_id}/revoke`

Permanently turn off an API key. This can't be undone.

The key's `status` becomes `archived`, and requests that use it are refused. If the
revoke request returns a 5xx error, the API key might still work, so send the request again.
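
Because a 5xx response leaves the key's state uncertain, a caller can loop until it sees a definite answer. A minimal sketch follows; the name `revoke_api_key`, the limit of five attempts, the growing delay, and retrying on connection failures are all assumptions rather than documented requirements.

```bash
# Hypothetical helper: revoke_api_key API_KEY_ID
# Assumptions: five attempts, a delay that grows by one second each time,
# and connection failures (recorded as 000) treated like 5xx errors.
revoke_api_key() {
  attempt=1
  while [ "$attempt" -le 5 ]; do
    # Discard the body and capture only the HTTP status code.
    http_code=$(curl -sS -o /dev/null -w '%{http_code}' -X POST \
      "https://api.anthropic.com/v1/organizations/api_keys/$1/revoke" \
      -H 'Content-Length: 0' \
      -H 'anthropic-version: 2026-10-21' \
      -H "Authorization: Bearer $ANTHROPIC_API_KEY") || http_code=000
    case "$http_code" in
      2??) return 0 ;;               # revoked
      5?? | 000) sleep "$attempt" ;; # the key might still work, so try again
      *) echo "revoke failed: HTTP $http_code" >&2; return 1 ;;
    esac
    attempt=$((attempt + 1))
  done
  echo "revoke not confirmed; the key might still work" >&2
  return 1
}
```

A nonzero exit from `revoke_api_key "$API_KEY_ID"` is best read as "not confirmed", so the key should be treated as live until a later call succeeds.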

#### Path parameters

- `api_key_id: string`

  ID of the API key.

#### Headers

- `"anthropic-version": optional string`

  The version of the Claude API you want to use.

  Read more about versioning and our version history [here](https://platform.claude.com/docs/en/api/versioning?sdk=http).

#### Returns

- `BetaAPIKey object`

  - `type: "api_key"`

    Object type.

    For API Keys, this is always `"api_key"`.

    default: api_key

  - `id: string`

    ID of the API key.

  - `created_at: string`

    RFC 3339 datetime string indicating when the API key was created.

    format: date-time

  - `created_by: BetaAPIKeyCreatedBy or null`

    The ID and type of the actor that created the API key, or `null` when the
    creator is not recorded (legacy, workload-identity-federated, or
    system-created keys).

    - `type: "service_account" or "user"`

      Type of the actor that created the object.

      - `"service_account"`

      - `"user"`

    - `id: string`

      ID of the actor that created the object.

  - `expires_at: string or null`

    RFC 3339 datetime string indicating when the API key expires, or `null` if it never expires.

    format: date-time

  - `key_type: BetaAPIKeyType`

    Type of the API key.

    - `"user"` or `"service_account"`: acts as the user or service account in `principal`.
    - `"legacy_workspace"`: has a Workspace and no `principal`.
    - `"legacy_admin"`: an Admin API key, which has no Workspace and no `principal`.

    No key type will ever need extra fields of its own, because `principal` and `scope` hold that data.

    - `"legacy_admin"`

    - `"legacy_workspace"`

    - `"service_account"`

    - `"user"`

  - `name: string`

    Name of the API key.

  - `partial_key_hint: string or null`

    Partially redacted hint for the API key.

  - `principal: BetaAPIKeyUserActor or BetaAPIKeyServiceAccountActor or null`

    The principal the API key acts as (a User or a Service Account), or `null` if the API key is not bound to a principal.

    - `BetaAPIKeyUserActor object`

      - `type: "user_actor"`

        Principal type. Always `"user_actor"` for a User.

        default: user_actor

      - `user_id: string`

        ID of the User the API key acts as.

    - `BetaAPIKeyServiceAccountActor object`

      - `type: "service_account_actor"`

        Principal type. Always `"service_account_actor"` for a Service Account.

        default: service_account_actor

      - `service_account_id: string`

        ID of the Service Account the API key acts as.

  - `scope: BetaAPIKeyOrganizationScope or BetaAPIKeyWorkspaceScope`

    Where the API key belongs. A key with a Workspace has `{"type": "workspace", "workspace_id": "wrkspc_..."}`, with the Workspace's real ID even when it is the organization's default Workspace. An Admin API key, or a principal-bound API key that has no Workspace, has `{"type": "organization"}`.

    - `BetaAPIKeyOrganizationScope object`

      - `type: "organization"`

        Scope type. Always `"organization"`: the API key has no Workspace. Only a principal-bound API key or an Admin API key can have this scope.

        default: organization

    - `BetaAPIKeyWorkspaceScope object`

      - `type: "workspace"`

        Scope type. Always `"workspace"`: the API key belongs to one Workspace.

        default: workspace

      - `workspace_id: string`

        ID of the Workspace the API key belongs to, including when it is the organization's default Workspace.

  - `status: "active" or "archived" or "expired" or "inactive"`

    Status of the API key.

    - `"active"`

    - `"archived"`

    - `"expired"`

    - `"inactive"`

#### Errors

Any method can also return the general [HTTP errors](https://platform.claude.com/docs/en/api/errors?sdk=http).

Each code below is the value of `error.details.error_code` in the response body.

- `api_key_requester_unconfirmed` (HTTP status 403)

  The API could not confirm that this request came from your organization, so it refused a change to an API key.

  - If you were updating an API key, the key did not change.
  - If you were archiving a service account, it is archived, but some of its API keys are not.
  - If you were removing a user, they are still a member, but they may be signed out and some of their API keys may be turned off.

  It is safe to send the same request again. If the error continues, contact Anthropic support and give them the `request_id` from this response.

- `sandbox_egress_restricted` (HTTP status 403)

  The request came from a Claude sandbox with restricted network access, and such a sandbox is not allowed to make this request. Send it from outside the sandbox, or from a sandbox with unrestricted network access.

#### Example

```bash
curl https://api.anthropic.com/v1/organizations/api_keys/$API_KEY_ID/revoke \
    -X POST \
    -H 'Content-Length: 0' \
    -H 'anthropic-version: 2026-10-21' \
    -H "Authorization: Bearer $ANTHROPIC_API_KEY"
```

##### Response (200)

```json
{
  "id": "apikey_01BcDeFgHjKmNpQrStUvWxYz",
  "created_at": "2024-10-30T23:58:27.427722Z",
  "created_by": {
    "id": "user_01WxYzAbCdEfGhJkMnPqRsTu",
    "type": "user"
  },
  "expires_at": "2024-10-30T23:58:27.427722Z",
  "key_type": "user",
  "name": "Developer Key",
  "partial_key_hint": "sk-ant-api03-R2D...igAA",
  "principal": {
    "type": "user_actor",
    "user_id": "user_01WxYzAbCdEfGhJkMnPqRsTu"
  },
  "scope": {
    "type": "workspace",
    "workspace_id": "wrkspc_01AbCdEfGhJkLmNpQrStUvWx"
  },
  "status": "active",
  "type": "api_key"
}
```

## Organization › External Keys

### Create External Key

**POST** `/v1/organizations/external_keys`

Create an external key config owned by the caller's organization.

#### Headers

- `"anthropic-version": optional string`

  The version of the Claude API you want to use.

  Read more about versioning and our version history [here](https://platform.claude.com/docs/en/api/versioning?sdk=http).

#### Body parameters

- `provider_config: BetaAWSExternalKeyConfig or BetaGCPExternalKeyConfig or BetaAzureExternalKeyConfigParam`

  KMS provider identity and authentication details.

  - `BetaAWSExternalKeyConfig object`

    - `type: "aws"`

    - `kms_arn: string`

      Full ARN of the AWS KMS key. On Claude Platform on AWS, alias ARNs are rejected, and your organization's own key must be a single-Region key.

      maxLength: 2048

    - `region: optional string or null`

      AWS region. Derived from `kms_arn` if omitted.

    - `role_arn: optional string or null`

      **Deprecated**: Leave this field out.

      IAM role ARN. This field is ignored.

  - `BetaGCPExternalKeyConfig object`

    - `type: "gcp"`

    - `key_name: string`

      Full resource name of the Cloud KMS key.

  - `BetaAzureExternalKeyConfigParam object`

    Azure Key Vault provider configuration.

    - `type: "azure"`

    - `key_name: string`

      Name of the key within the vault.

    - `tenant_id: string`

      Azure AD tenant ID.

    - `vault_uri: string`

      Key Vault data-plane URI: `https://{vault-name}.vault.azure.net` or `https://{hsm-name}.managedhsm.azure.net`.

    - `client_id: optional string or null`

      Azure AD application (client) ID. Omit to use Anthropic's multitenant app. Provide only if using a single-tenant app registration in the customer's directory.

- `display_name: optional string or null`

  Human-friendly display name.

  minLength: 1, maxLength: 255

- `geo: optional "us"`

  Data residency geo. Only `us` is supported.

- `user_profile_id: optional string or null`

  ID of a user profile to bind the key to. A user profile represents one of your customers, so bind a customer's key to that customer's user profile. Omit this field only for your organization's own key, never for a customer's.

  A key bound to a user profile can only be attached to a Workspace that has the same user profile, and the binding cannot be changed later. A key created without a user profile ID can't be attached to a Workspace that has a user profile, and you can't add a user profile to the key later.
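
The `gcp` and `azure` variants of `provider_config` and the optional `user_profile_id` can be assembled as in this sketch. The function names are hypothetical, and building JSON with `printf` assumes the values contain no quotes or backslashes.

```bash
# Hypothetical helpers. Assumption: arguments need no JSON escaping.

# gcp_config KEY_RESOURCE_NAME
gcp_config() {
  printf '{"type": "gcp", "key_name": "%s"}' "$1"
}

# azure_config VAULT_URI KEY_NAME TENANT_ID
# client_id is omitted, which selects Anthropic's multitenant app.
azure_config() {
  printf '{"type": "azure", "vault_uri": "%s", "key_name": "%s", "tenant_id": "%s"}' \
    "$1" "$2" "$3"
}

# create_external_key PROVIDER_CONFIG_JSON [USER_PROFILE_ID]
# Leave out USER_PROFILE_ID only for the organization's own key.
create_external_key() {
  if [ -n "${2:-}" ]; then
    body=$(printf '{"provider_config": %s, "user_profile_id": "%s"}' "$1" "$2")
  else
    body=$(printf '{"provider_config": %s}' "$1")
  fi
  curl -sS https://api.anthropic.com/v1/organizations/external_keys \
    -H 'Content-Type: application/json' \
    -H 'anthropic-version: 2026-10-21' \
    -H "Authorization: Bearer $ANTHROPIC_API_KEY" \
    -d "$body"
}
```

With placeholder names, a customer's Cloud KMS key might be registered as `create_external_key "$(gcp_config projects/my-project/locations/us/keyRings/my-ring/cryptoKeys/my-key)" "$USER_PROFILE_ID"`.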

#### Returns

- `BetaExternalKey object`

  CMEK external key config belonging to the caller's organization.

  Configs are organization-scoped. Workspaces attach to a config; once any
  workspace references it, the provider fields become effectively immutable
  (existing encrypted data needs the config for decryption).

  - `type: "external_key"`

    default: external_key

  - `id: string`

    Identifier of the external key config: a tagged ID prefixed `ekey_`, or, on Claude Platform on AWS, an AWS KMS key's ARN.

  - `attachment: BetaExternalKeyAttachedAttachment or BetaExternalKeyUnattachedAttachment`

    Whether any workspace uses this config to encrypt its data. Live and archived workspaces count (an archived workspace's data remains encrypted under the config); deleted workspaces do not. Only an attached config is used by the encryption path; an `unattached` config is inert and can be deleted.

    - `BetaExternalKeyAttachedAttachment object`

      - `type: "attached"`

        default: attached

    - `BetaExternalKeyUnattachedAttachment object`

      - `type: "unattached"`

        default: unattached

  - `created_at: string`

    format: date-time

  - `display_name: string or null`

    Human-friendly display name, or `null` if none was set.

  - `geo: string`

    Data residency geo. Selects the region this key is used in.

  - `provider_config: BetaAWSExternalKeyConfig or BetaGCPExternalKeyConfig or BetaAzureExternalKeyConfig`

    KMS provider identity and authentication details.

    - `BetaAWSExternalKeyConfig object`

      - `type: "aws"`

      - `kms_arn: string`

        Full ARN of the AWS KMS key. On Claude Platform on AWS, alias ARNs are rejected, and your organization's own key must be a single-Region key.

        maxLength: 2048

      - `region: optional string or null`

        AWS region. Derived from `kms_arn` if omitted.

      - `role_arn: optional string or null`

        **Deprecated**: Leave this field out.

        IAM role ARN. This field is ignored.

    - `BetaGCPExternalKeyConfig object`

      - `type: "gcp"`

      - `key_name: string`

        Full resource name of the Cloud KMS key.

    - `BetaAzureExternalKeyConfig object`

      - `type: "azure"`

      - `key_name: string`

        Name of the key within the vault.

      - `tenant_id: string`

        Azure AD tenant ID.

      - `vault_uri: string`

        Key Vault data-plane URI: `https://{vault-name}.vault.azure.net` or `https://{hsm-name}.managedhsm.azure.net`.

      - `client_id: optional string or null`

        Azure AD application (client) ID. Omit to use Anthropic's multitenant app. Provide only if using a single-tenant app registration in the customer's directory.

  - `updated_at: string`

    format: date-time

  - `user_profile_id: string or null`

    ID of the user profile the key is bound to, or `null` if the key is not bound to one. A key bound to a user profile can only be attached to a Workspace that has the same user profile. A key that isn't bound can only be attached to a Workspace that has no user profile.
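
The two `user_profile_id` rules reduce to a single equality check. In this sketch `profiles_match` is a hypothetical name, an empty string is assumed to stand for `null`, and only the user profile rule is modeled, so the API may apply other checks.

```bash
# Hypothetical helper: profiles_match KEY_PROFILE_ID WORKSPACE_PROFILE_ID
# Assumption: an empty string stands for "no user profile" (null).
# Bound key:   the Workspace must have the same profile ID.
# Unbound key: the Workspace must have no profile, so both values are empty.
profiles_match() {
  [ "$1" = "$2" ]
}
```

For example, `profiles_match "" ""` succeeds, while `profiles_match "" uprof_01SDCCSbTxrXDpWc1phhtcfK` fails.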

#### Errors

Any method can also return the general [HTTP errors](https://platform.claude.com/docs/en/api/errors?sdk=http).

Each code below is the value of `error.details.error_code` in the response body.

- `user_profile_not_found` (HTTP status 400)

  The request depends on a user profile that does not exist in the organization or is no longer active. The request either names this user profile by ID, or names a resource, such as an External Key, that is bound to it.

- `sandbox_egress_restricted` (HTTP status 403)

  The request came from a Claude sandbox with restricted network access, and such a sandbox is not allowed to make this request. Send it from outside the sandbox, or from a sandbox with unrestricted network access.

#### Example

```bash
curl https://api.anthropic.com/v1/organizations/external_keys \
    -H 'Content-Type: application/json' \
    -H 'anthropic-version: 2026-10-21' \
    -H "Authorization: Bearer $ANTHROPIC_API_KEY" \
    -d '{
          "provider_config": {
            "kms_arn": "arn:aws:kms:us-east-1:111122223333:key/abcd1234-5678-90ab-cdef-000011112222",
            "type": "aws"
          },
          "user_profile_id": "uprof_01SDCCSbTxrXDpWc1phhtcfK"
        }'
```

##### Response (200)

```json
{
  "id": "ekey_01SDCCSbTxrXDpWc1phhtcfK",
  "attachment": {
    "type": "attached"
  },
  "created_at": "2024-10-30T23:58:27.427722Z",
  "display_name": "prod-us-key",
  "geo": "us",
  "provider_config": {
    "kms_arn": "arn:aws:kms:us-east-1:111122223333:key/abcd1234-5678-90ab-cdef-000011112222",
    "type": "aws",
    "region": "us-east-1",
    "role_arn": "arn:aws:iam::111122223333:role/anthropic-cmek"
  },
  "type": "external_key",
  "updated_at": "2024-10-30T23:58:27.427722Z",
  "user_profile_id": "uprof_01SDCCSbTxrXDpWc1phhtcfK"
}
```

#### Example (Claude Platform on AWS)

```bash
curl https://aws-external-anthropic.$AWS_REGION.api.aws/v1/organizations/external_keys \
    -H 'Content-Type: application/json' \
    -H 'anthropic-version: 2026-10-21' \
    --aws-sigv4 "aws:amz:$AWS_REGION:aws-external-anthropic" \
    --user "$AWS_ACCESS_KEY_ID:$AWS_SECRET_ACCESS_KEY" \
    -H "x-amz-security-token: $AWS_SESSION_TOKEN" \
    -H "anthropic-workspace-id: $ANTHROPIC_AWS_WORKSPACE_ID" \
    -d '{
          "provider_config": {
            "kms_arn": "arn:aws:kms:us-east-1:111122223333:key/abcd1234-5678-90ab-cdef-000011112222",
            "type": "aws"
          },
          "user_profile_id": "uprof_01SDCCSbTxrXDpWc1phhtcfK"
        }'
```
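
On Claude Platform on AWS, the `kms_arn` restrictions can be checked locally before sending the request. This sketch relies on the AWS ARN layout (`arn:partition:kms:region:account:resource`) and on multi-Region key IDs starting with `mrk-`; `check_kms_arn` and its `own`/`customer` argument are hypothetical, and the API's own validation may differ.

```bash
# Hypothetical helper: check_kms_arn KMS_ARN OWNER
# OWNER is "own" (your organization's key) or "customer".
# Prints the ARN's region on success; fails on ARNs expected to be rejected.
check_kms_arn() {
  case "$1" in
    arn:*:kms:*:*:alias/*)
      echo "alias ARNs are rejected" >&2
      return 1 ;;
    arn:*:kms:*:*:key/mrk-*)
      # The single-Region rule is stated only for the organization's own key.
      if [ "$2" = own ]; then
        echo "your own key must be a single-Region key" >&2
        return 1
      fi ;;
    arn:*:kms:*:*:key/*)
      ;;
    *)
      echo "not a KMS key ARN" >&2
      return 1 ;;
  esac
  # The region is the fourth colon-separated field of an ARN.
  printf '%s\n' "$1" | cut -d: -f4
}
```

For the ARN used in the request, the helper prints `us-east-1`.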

#### Example (Google Cloud, Anthropic managed)

```bash
curl https://claude.googleapis.com/v1/projects/$ANTHROPIC_GOOGLE_CLOUD_PROJECT/locations/global/claudeOrganization/invoke/v1/organizations/external_keys \
    -H 'Content-Type: application/json' \
    -H 'anthropic-version: 2026-10-21' \
    -H "Authorization: Bearer $(gcloud auth application-default print-access-token)" \
    -d '{
          "provider_config": {
            "kms_arn": "arn:aws:kms:us-east-1:111122223333:key/abcd1234-5678-90ab-cdef-000011112222",
            "type": "aws"
          },
          "user_profile_id": "uprof_01SDCCSbTxrXDpWc1phhtcfK"
        }'
```

### List External Keys

**GET** `/v1/organizations/external_keys`

List external key configs in the caller's organization.

Results are ordered by creation time (newest first). Use the
`next_page` cursor from the response to fetch subsequent pages.
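
A minimal pagination loop might look like the following. `list_external_keys` is a hypothetical name, and the `sed` extraction assumes the cursor contains no escaped quotes (a real JSON parser is more robust).

```bash
# Hypothetical helper: print every page of results, one response body at a time.
list_external_keys() {
  cursor=""
  while :; do
    # Send the page parameter only after the first request.
    if [ -n "$cursor" ]; then
      set -- --data-urlencode "page=$cursor"
    else
      set --
    fi
    # -G moves the data arguments into the query string of a GET request.
    body=$(curl -sS --fail -G \
      https://api.anthropic.com/v1/organizations/external_keys \
      -H 'anthropic-version: 2026-10-21' \
      -H "Authorization: Bearer $ANTHROPIC_API_KEY" \
      --data 'limit=100' "$@") || return 1
    printf '%s\n' "$body"
    # Assumption: no escaped quotes in the cursor. A null next_page yields "".
    cursor=$(printf '%s\n' "$body" | sed -n 's/.*"next_page": *"\([^"]*\)".*/\1/p')
    [ -n "$cursor" ] || break
  done
}
```

The cursor is opaque, so the loop URL-encodes it and passes it back unchanged instead of inspecting it.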

#### Query parameters

- `limit: optional number`

  Number of results per page.

  default: 20, minimum: 1, maximum: 100

- `page: optional string`

  Opaque cursor from a previous response's `next_page`.

#### Headers

- `"anthropic-version": optional string`

  The version of the Claude API you want to use.

  Read more about versioning and our version history [here](https://platform.claude.com/docs/en/api/versioning?sdk=http).

#### Returns

- `data: array of BetaExternalKey`

  - `type: "external_key"`

    default: external_key

  - `id: string`

    Identifier of the external key config: a tagged ID prefixed `ekey_`, or, on Claude Platform on AWS, an AWS KMS key's ARN.

  - `attachment: BetaExternalKeyAttachedAttachment or BetaExternalKeyUnattachedAttachment`

    Whether any workspace uses this config to encrypt its data. Live and archived workspaces count (an archived workspace's data remains encrypted under the config); deleted workspaces do not. Only an attached config is used by the encryption path; an `unattached` config is inert and can be deleted.

    - `BetaExternalKeyAttachedAttachment object`

      - `type: "attached"`

        default: attached

    - `BetaExternalKeyUnattachedAttachment object`

      - `type: "unattached"`

        default: unattached

  - `created_at: string`

    format: date-time

  - `display_name: string or null`

    Human-friendly display name, or `null` if none was set.

  - `geo: string`

    Data residency geo. Selects the region this key is used in.

  - `provider_config: BetaAWSExternalKeyConfig or BetaGCPExternalKeyConfig or BetaAzureExternalKeyConfig`

    KMS provider identity and authentication details.

    - `BetaAWSExternalKeyConfig object`

      - `type: "aws"`

      - `kms_arn: string`

        Full ARN of the AWS KMS key. On Claude Platform on AWS, alias ARNs are rejected, and your organization's own key must be a single-Region key.

        maxLength: 2048

      - `region: optional string or null`

        AWS region. Derived from `kms_arn` if omitted.

      - `role_arn: optional string or null`

        **Deprecated**: Leave this field out.

        IAM role ARN. This field is ignored.

    - `BetaGCPExternalKeyConfig object`

      - `type: "gcp"`

      - `key_name: string`

        Full resource name of the Cloud KMS key.

    - `BetaAzureExternalKeyConfig object`

      - `type: "azure"`

      - `key_name: string`

        Name of the key within the vault.

      - `tenant_id: string`

        Azure AD tenant ID.

      - `vault_uri: string`

        Key Vault data-plane URI: `https://{vault-name}.vault.azure.net` or `https://{hsm-name}.managedhsm.azure.net`.

      - `client_id: optional string or null`

        Azure AD application (client) ID. Omit to use Anthropic's multitenant app. Provide only if using a single-tenant app registration in the customer's directory.

  - `updated_at: string`

    format: date-time

  - `user_profile_id: string or null`

    ID of the user profile the key is bound to, or `null` if the key is not bound to one. A key bound to a user profile can only be attached to a Workspace that has the same user profile. A key that isn't bound can only be attached to a Workspace that has no user profile.

- `next_page: string or null`

  Opaque cursor for the next page, or `null` if there are no more results. Pass it as `?page=` to fetch the next page.

#### Example

```bash
curl https://api.anthropic.com/v1/organizations/external_keys \
    -H 'anthropic-version: 2026-10-21' \
    -H "Authorization: Bearer $ANTHROPIC_API_KEY"
```

##### Response (200)

```json
{
  "data": [
    {
      "id": "ekey_01SDCCSbTxrXDpWc1phhtcfK",
      "attachment": {
        "type": "attached"
      },
      "created_at": "2024-10-30T23:58:27.427722Z",
      "display_name": "prod-us-key",
      "geo": "us",
      "provider_config": {
        "kms_arn": "arn:aws:kms:us-east-1:111122223333:key/abcd1234-5678-90ab-cdef-000011112222",
        "type": "aws",
        "region": "us-east-1",
        "role_arn": "arn:aws:iam::111122223333:role/anthropic-cmek"
      },
      "type": "external_key",
      "updated_at": "2024-10-30T23:58:27.427722Z",
      "user_profile_id": "uprof_01SDCCSbTxrXDpWc1phhtcfK"
    }
  ],
  "next_page": "next_page"
}
```

#### Example (Claude Platform on AWS)

```bash
curl https://aws-external-anthropic.$AWS_REGION.api.aws/v1/organizations/external_keys \
    -H 'anthropic-version: 2026-10-21' \
    --aws-sigv4 "aws:amz:$AWS_REGION:aws-external-anthropic" \
    --user "$AWS_ACCESS_KEY_ID:$AWS_SECRET_ACCESS_KEY" \
    -H "x-amz-security-token: $AWS_SESSION_TOKEN" \
    -H "anthropic-workspace-id: $ANTHROPIC_AWS_WORKSPACE_ID"
```

#### Example (Google Cloud, Anthropic managed)

```bash
curl https://claude.googleapis.com/v1/projects/$ANTHROPIC_GOOGLE_CLOUD_PROJECT/locations/global/claudeOrganization/invoke/v1/organizations/external_keys \
    -H 'anthropic-version: 2026-10-21' \
    -H "Authorization: Bearer $(gcloud auth application-default print-access-token)"
```

### Get External Key

**GET** `/v1/organizations/external_keys/{external_key_id}`

Retrieve a single external key config in the caller's organization by ID.

#### Path parameters

- `external_key_id: string`

  ID of the External Key.

  maxLength: 2048

#### Headers

- `"anthropic-version": optional string`

  The version of the Claude API you want to use.

  Read more about versioning and our version history [here](https://platform.claude.com/docs/en/api/versioning?sdk=http).

#### Returns

- `BetaExternalKey object`

  CMEK external key config belonging to the caller's organization.

  Configs are organization-scoped. Workspaces attach to a config; once any
  workspace references it, the provider fields become effectively immutable
  (existing encrypted data needs the config for decryption).

  - `type: "external_key"`

    default: external_key

  - `id: string`

    Identifier of the external key config: a tagged ID prefixed `ekey_`, or, on Claude Platform on AWS, an AWS KMS key's ARN.

  - `attachment: BetaExternalKeyAttachedAttachment or BetaExternalKeyUnattachedAttachment`

    Whether any workspace uses this config to encrypt its data. Live and archived workspaces count (an archived workspace's data remains encrypted under the config); deleted workspaces do not. Only an attached config is used by the encryption path; an `unattached` config is inert and can be deleted.

    - `BetaExternalKeyAttachedAttachment object`

      - `type: "attached"`

        default: attached

    - `BetaExternalKeyUnattachedAttachment object`

      - `type: "unattached"`

        default: unattached

  - `created_at: string`

    format: date-time

  - `display_name: string or null`

    Human-friendly display name, or `null` if none was set.

  - `geo: string`

    Data residency geo. Selects the region this key is used in.

  - `provider_config: BetaAWSExternalKeyConfig or BetaGCPExternalKeyConfig or BetaAzureExternalKeyConfig`

    KMS provider identity and authentication details.

    - `BetaAWSExternalKeyConfig object`

      - `type: "aws"`

      - `kms_arn: string`

        Full ARN of the AWS KMS key. On Claude Platform on AWS, alias ARNs are rejected, and your organization's own key must be a single-Region key.

        maxLength: 2048

      - `region: optional string or null`

        AWS region. Derived from `kms_arn` if omitted.

      - `role_arn: optional string or null`

        **Deprecated**: Leave this field out.

        IAM role ARN. This field is ignored.

    - `BetaGCPExternalKeyConfig object`

      - `type: "gcp"`

      - `key_name: string`

        Full resource name of the Cloud KMS key.

    - `BetaAzureExternalKeyConfig object`

      - `type: "azure"`

      - `key_name: string`

        Name of the key within the vault.

      - `tenant_id: string`

        Azure AD tenant ID.

      - `vault_uri: string`

        Key Vault data-plane URI: `https://{vault-name}.vault.azure.net` or `https://{hsm-name}.managedhsm.azure.net`.

      - `client_id: optional string or null`

        Azure AD application (client) ID. Omit to use Anthropic's multitenant app. Provide only if using a single-tenant app registration in the customer's directory.

  - `updated_at: string`

    format: date-time

  - `user_profile_id: string or null`

    ID of the user profile the key is bound to, or `null` if the key is not bound to one. A key bound to a user profile can only be attached to a Workspace that has the same user profile. A key that isn't bound can only be attached to a Workspace that has no user profile.
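
One use of this endpoint is reading `attachment` before a cleanup step. In this sketch `is_unattached` is a hypothetical name, and the `grep` match assumes that `"type": "unattached"` appears only inside the `attachment` object.

```bash
# Hypothetical helper: is_unattached EXTERNAL_KEY_ID
# Exit status: 0 unattached, 1 attached, 2 the request failed.
is_unattached() {
  body=$(curl -sS --fail \
    "https://api.anthropic.com/v1/organizations/external_keys/$1" \
    -H 'anthropic-version: 2026-10-21' \
    -H "Authorization: Bearer $ANTHROPIC_API_KEY") || return 2
  # Assumption: only the attachment object can have this type value.
  printf '%s\n' "$body" | grep -q '"type": *"unattached"'
}
```

The separate status for a failed request keeps a network error from being mistaken for either attachment state.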

#### Example

```bash
curl https://api.anthropic.com/v1/organizations/external_keys/$EXTERNAL_KEY_ID \
    -H 'anthropic-version: 2026-10-21' \
    -H "Authorization: Bearer $ANTHROPIC_API_KEY"
```

##### Response (200)

```json
{
  "id": "ekey_01SDCCSbTxrXDpWc1phhtcfK",
  "attachment": {
    "type": "attached"
  },
  "created_at": "2024-10-30T23:58:27.427722Z",
  "display_name": "prod-us-key",
  "geo": "us",
  "provider_config": {
    "kms_arn": "arn:aws:kms:us-east-1:111122223333:key/abcd1234-5678-90ab-cdef-000011112222",
    "type": "aws",
    "region": "us-east-1",
    "role_arn": "arn:aws:iam::111122223333:role/anthropic-cmek"
  },
  "type": "external_key",
  "updated_at": "2024-10-30T23:58:27.427722Z",
  "user_profile_id": "uprof_01SDCCSbTxrXDpWc1phhtcfK"
}
```

#### Example (Claude Platform on AWS)

```bash
curl https://aws-external-anthropic.$AWS_REGION.api.aws/v1/organizations/external_keys/$EXTERNAL_KEY_ID \
    -H 'anthropic-version: 2026-10-21' \
    --aws-sigv4 "aws:amz:$AWS_REGION:aws-external-anthropic" \
    --user "$AWS_ACCESS_KEY_ID:$AWS_SECRET_ACCESS_KEY" \
    -H "x-amz-security-token: $AWS_SESSION_TOKEN" \
    -H "anthropic-workspace-id: $ANTHROPIC_AWS_WORKSPACE_ID"
```

#### Example (Google Cloud, Anthropic managed)

```bash
curl https://claude.googleapis.com/v1/projects/$ANTHROPIC_GOOGLE_CLOUD_PROJECT/locations/global/claudeOrganization/invoke/v1/organizations/external_keys/$EXTERNAL_KEY_ID \
    -H 'anthropic-version: 2026-10-21' \
    -H "Authorization: Bearer $(gcloud auth application-default print-access-token)"
```

### Update External Key

**POST** `/v1/organizations/external_keys/{external_key_id}`

Partially update an external key config. Omitted fields are left unchanged.

`display_name` is always editable. `geo` and `provider_config` cannot
be changed once any workspace references this config, and a Google Cloud
key's provider and `key_name` cannot be changed at all.
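
These rules can be summarized as a small lookup. The sketch assumes that "a workspace references this config" corresponds to `attachment.type` being `attached`, and it treats a Google Cloud `provider_config` as fixed because `type` and `key_name` are its only fields. `can_update` is a hypothetical name, and the API can still refuse an update for other reasons, such as `external_key_in_workspace_policy`.

```bash
# Hypothetical helper: can_update FIELD ATTACHMENT_TYPE PROVIDER_TYPE
# Assumption: ATTACHMENT_TYPE "attached" means a workspace references the config.
can_update() {
  case "$1" in
    display_name)
      return 0 ;; # always editable
    geo)
      [ "$2" = unattached ] ;;
    provider_config)
      # A gcp config has only type and key_name, and neither can change.
      [ "$2" = unattached ] && [ "$3" != gcp ] ;;
    *)
      return 1 ;; # not a body parameter of this endpoint
  esac
}
```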

#### Path parameters

- `external_key_id: string`

  ID of the External Key.

  maxLength: 2048

#### Headers

- `"anthropic-version": optional string`

  The version of the Claude API you want to use.

  Read more about versioning and our version history [here](https://platform.claude.com/docs/en/api/versioning?sdk=http).

#### Body parameters

- `display_name: optional string or null`

  Human-friendly display name.

  minLength: 1, maxLength: 255

- `geo: optional "us" or null`

  Data residency geo. Only `us` is supported.

- `provider_config: optional BetaAWSExternalKeyConfig or BetaGCPExternalKeyConfig or BetaAzureExternalKeyConfigParam or null`

  KMS provider identity and authentication details.

  - `BetaAWSExternalKeyConfig object`

    - `type: "aws"`

    - `kms_arn: string`

      Full ARN of the AWS KMS key. On Claude Platform on AWS, alias ARNs are rejected, and your organization's own key must be a single-Region key.

      maxLength: 2048

    - `region: optional string or null`

      AWS region. Derived from `kms_arn` if omitted.

    - `role_arn: optional string or null`

      **Deprecated**: Leave this field out.

      IAM role ARN. This field is ignored.

  - `BetaGCPExternalKeyConfig object`

    - `type: "gcp"`

    - `key_name: string`

      Full resource name of the Cloud KMS key.

  - `BetaAzureExternalKeyConfigParam object`

    Azure Key Vault provider configuration.

    - `type: "azure"`

    - `key_name: string`

      Name of the key within the vault.

    - `tenant_id: string`

      Azure AD tenant ID.

    - `vault_uri: string`

      Key Vault data-plane URI: `https://{vault-name}.vault.azure.net` or `https://{hsm-name}.managedhsm.azure.net`.

    - `client_id: optional string or null`

      Azure AD application (client) ID. Omit to use Anthropic's multitenant app. Provide only if using a single-tenant app registration in the customer's directory.

#### Returns

- `BetaExternalKey object`

  CMEK external key config belonging to the caller's organization.

  Configs are organization-scoped. Workspaces attach to a config; once any
  workspace references it, the provider fields become effectively immutable
  (existing encrypted data needs the config for decryption).

  - `type: "external_key"`

    default: external_key

  - `id: string`

    Identifier of the external key config: a tagged ID prefixed `ekey_`, or, on Claude Platform on AWS, an AWS KMS key's ARN.

  - `attachment: BetaExternalKeyAttachedAttachment or BetaExternalKeyUnattachedAttachment`

    Whether any workspace uses this config to encrypt its data. Live and archived workspaces count (an archived workspace's data remains encrypted under the config); deleted workspaces do not. Only an attached config is used by the encryption path; an `unattached` config is inert and can be deleted.

    - `BetaExternalKeyAttachedAttachment object`

      - `type: "attached"`

        default: attached

    - `BetaExternalKeyUnattachedAttachment object`

      - `type: "unattached"`

        default: unattached

  - `created_at: string`

    format: date-time

  - `display_name: string or null`

    Human-friendly display name, or `null` if none was set.

  - `geo: string`

    Data residency geo. Selects the region this key is used in.

  - `provider_config: BetaAWSExternalKeyConfig or BetaGCPExternalKeyConfig or BetaAzureExternalKeyConfig`

    KMS provider identity and authentication details.

    - `BetaAWSExternalKeyConfig object`

      - `type: "aws"`

      - `kms_arn: string`

        Full ARN of the AWS KMS key. On Claude Platform on AWS, alias ARNs are rejected, and your organization's own key must be a single-Region key.

        maxLength: 2048

      - `region: optional string or null`

        AWS region. Derived from `kms_arn` if omitted.

      - `role_arn: optional string or null`

        **Deprecated**: Leave this field out.

        IAM role ARN. This field is ignored.

    - `BetaGCPExternalKeyConfig object`

      - `type: "gcp"`

      - `key_name: string`

        Full resource name of the Cloud KMS key.

    - `BetaAzureExternalKeyConfig object`

      - `type: "azure"`

      - `key_name: string`

        Name of the key within the vault.

      - `tenant_id: string`

        Azure AD tenant ID.

      - `vault_uri: string`

        Key Vault data-plane URI: `https://{vault-name}.vault.azure.net` or `https://{hsm-name}.managedhsm.azure.net`.

      - `client_id: optional string or null`

        Azure AD application (client) ID. Omit to use Anthropic's multitenant app. Provide only if using a single-tenant app registration in the customer's directory.

  - `updated_at: string`

    format: date-time

  - `user_profile_id: string or null`

    ID of the user profile the key is bound to, or null if the key is not bound to one. A key bound to a user profile can only be attached to a Workspace that has the same user profile. A key that isn't bound can only be attached to a Workspace that has no user profile.
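
The two `user_profile_id` rules reduce to one comparison: the key's profile and the Workspace's profile must be equal, with "no profile" treated as a value of its own. A minimal client-side sketch, assuming you represent null as an empty string; `can_attach_key` is a hypothetical helper, not part of the API.

```bash
# Hypothetical helper. Pass "" for a null user profile ID.
# Succeeds when both IDs match, including when both are empty.
can_attach_key() {
  key_profile="$1"
  workspace_profile="$2"
  [ "$key_profile" = "$workspace_profile" ]
}

# A bound key and a Workspace with no user profile do not match.
if can_attach_key "uprof_01SDCCSbTxrXDpWc1phhtcfK" ""; then
  echo "attachable"
else
  echo "profile mismatch"  # this branch runs
fi
```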

#### Errors

Any method can also return the general [HTTP errors](https://platform.claude.com/docs/en/api/errors?sdk=http).

Each code below is the value of `error.details.error_code` in the response body.

- `external_key_in_workspace_policy` (HTTP status 400)

  The External Key can't be deleted or reconfigured while the organization's Workspace Policy lists it as an allowed key.

- `sandbox_egress_restricted` (HTTP status 403)

  The request came from a Claude sandbox with restricted network access, and such sandboxes can't make this request. Send it from outside the sandbox, or from a sandbox with unrestricted network access.

#### Example

```bash
curl https://api.anthropic.com/v1/organizations/external_keys/$EXTERNAL_KEY_ID \
    -H 'Content-Type: application/json' \
    -H 'anthropic-version: 2026-10-21' \
    -H "Authorization: Bearer $ANTHROPIC_API_KEY" \
    -d '{}'
```

##### Response (200)

```json
{
  "id": "ekey_01SDCCSbTxrXDpWc1phhtcfK",
  "attachment": {
    "type": "attached"
  },
  "created_at": "2024-10-30T23:58:27.427722Z",
  "display_name": "prod-us-key",
  "geo": "us",
  "provider_config": {
    "kms_arn": "arn:aws:kms:us-east-1:111122223333:key/abcd1234-5678-90ab-cdef-000011112222",
    "type": "aws",
    "region": "us-east-1",
    "role_arn": "arn:aws:iam::111122223333:role/anthropic-cmek"
  },
  "type": "external_key",
  "updated_at": "2024-10-30T23:58:27.427722Z",
  "user_profile_id": "uprof_01SDCCSbTxrXDpWc1phhtcfK"
}
```
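
The `region` in this response matches the fourth colon-separated field of `kms_arn`. A rough pre-flight sketch for Claude Platform on AWS, assuming the standard AWS ARN layout and AWS's `mrk-` prefix for multi-Region key IDs; `kms_region` is a hypothetical helper.

```bash
# Hypothetical helper: print the region of a single-Region KMS key ARN.
# Assumed layout: arn:partition:kms:region:account-id:resource
kms_region() {
  region=$(printf '%s\n' "$1" | cut -d: -f4)
  resource=$(printf '%s\n' "$1" | cut -d: -f6-)
  case "$resource" in
    alias/*)   echo "alias ARN: pass the key ARN instead" >&2; return 1 ;;
    key/mrk-*) echo "multi-Region key: use a single-Region key" >&2; return 1 ;;
    key/*)     printf '%s\n' "$region" ;;
    *)         echo "not a KMS key ARN" >&2; return 1 ;;
  esac
}

kms_region "arn:aws:kms:us-east-1:111122223333:key/abcd1234-5678-90ab-cdef-000011112222"
# prints us-east-1
```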

#### Example (Claude Platform on AWS)

```bash
curl https://aws-external-anthropic.$AWS_REGION.api.aws/v1/organizations/external_keys/$EXTERNAL_KEY_ID \
    -H 'Content-Type: application/json' \
    -H 'anthropic-version: 2026-10-21' \
    --aws-sigv4 "aws:amz:$AWS_REGION:aws-external-anthropic" \
    --user "$AWS_ACCESS_KEY_ID:$AWS_SECRET_ACCESS_KEY" \
    -H "x-amz-security-token: $AWS_SESSION_TOKEN" \
    -H "anthropic-workspace-id: $ANTHROPIC_AWS_WORKSPACE_ID" \
    -d '{}'
```

#### Example (Google Cloud, Anthropic managed)

```bash
curl https://claude.googleapis.com/v1/projects/$ANTHROPIC_GOOGLE_CLOUD_PROJECT/locations/global/claudeOrganization/invoke/v1/organizations/external_keys/$EXTERNAL_KEY_ID \
    -H 'Content-Type: application/json' \
    -H 'anthropic-version: 2026-10-21' \
    -H "Authorization: Bearer $(gcloud auth application-default print-access-token)" \
    -d '{}'
```

### Delete External Key

**DELETE** `/v1/organizations/external_keys/{external_key_id}`

Delete an external key config.

The request is rejected if any workspace still references this config.

#### Path parameters

- `external_key_id: string`

  ID of the External Key.

  maxLength: 2048

#### Headers

- `"anthropic-version": optional string`

  The version of the Claude API you want to use.

  Read more about versioning and our version history [here](https://platform.claude.com/docs/en/api/versioning?sdk=http).

#### Returns

- `type: "external_key_deleted"`

  default: external_key_deleted

- `external_key_id: string`

  ID of the deleted External Key.

- `id: string`

  **Deprecated**: Use `external_key_id` instead; `id` always has the same value.

  ID of the deleted External Key.

#### Errors

Any method can also return the general [HTTP errors](https://platform.claude.com/docs/en/api/errors?sdk=http).

Each code below is the value of `error.details.error_code` in the response body.

- `external_key_in_workspace_policy` (HTTP status 400)

  The External Key can't be deleted or reconfigured while the organization's Workspace Policy lists it as an allowed key.

- `sandbox_egress_restricted` (HTTP status 403)

  The request came from a Claude sandbox with restricted network access, and such sandboxes can't make this request. Send it from outside the sandbox, or from a sandbox with unrestricted network access.
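
A script can branch on these codes to tell the operator what to fix. A minimal sketch, assuming `error_code` appears at most once in the body; `delete_external_key` is a hypothetical helper, and the `sed` extraction is a stand-in for a real JSON parser.

```bash
# Hypothetical helper: delete a key config and explain the documented errors.
delete_external_key() {
  body=$(curl -sS -X DELETE \
    "https://api.anthropic.com/v1/organizations/external_keys/$1" \
    -H 'anthropic-version: 2026-10-21' \
    -H "Authorization: Bearer $ANTHROPIC_API_KEY") || return 1

  # Extract error.details.error_code; empty when the body has none.
  code=$(printf '%s\n' "$body" |
    sed -n 's/.*"error_code"[[:space:]]*:[[:space:]]*"\([^"]*\)".*/\1/p')

  case "$code" in
    external_key_in_workspace_policy)
      echo "remove the key from the Workspace Policy first" >&2; return 1 ;;
    sandbox_egress_restricted)
      echo "retry from outside the restricted sandbox" >&2; return 1 ;;
  esac

  # Anything other than the deletion object is treated as a failure.
  case "$body" in
    *'"external_key_deleted"'*) echo "deleted $1" ;;
    *) printf '%s\n' "$body" >&2; return 1 ;;
  esac
}
```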

#### Example

```bash
curl https://api.anthropic.com/v1/organizations/external_keys/$EXTERNAL_KEY_ID \
    -X DELETE \
    -H 'anthropic-version: 2026-10-21' \
    -H "Authorization: Bearer $ANTHROPIC_API_KEY"
```

##### Response (200)

```json
{
  "id": "ekey_01AbCdEfGhIjKlMnOpQrStUv",
  "external_key_id": "ekey_01AbCdEfGhIjKlMnOpQrStUv",
  "type": "external_key_deleted"
}
```

#### Example (Claude Platform on AWS)

```bash
curl https://aws-external-anthropic.$AWS_REGION.api.aws/v1/organizations/external_keys/$EXTERNAL_KEY_ID \
    -X DELETE \
    -H 'anthropic-version: 2026-10-21' \
    --aws-sigv4 "aws:amz:$AWS_REGION:aws-external-anthropic" \
    --user "$AWS_ACCESS_KEY_ID:$AWS_SECRET_ACCESS_KEY" \
    -H "x-amz-security-token: $AWS_SESSION_TOKEN" \
    -H "anthropic-workspace-id: $ANTHROPIC_AWS_WORKSPACE_ID"
```

#### Example (Google Cloud, Anthropic managed)

```bash
curl https://claude.googleapis.com/v1/projects/$ANTHROPIC_GOOGLE_CLOUD_PROJECT/locations/global/claudeOrganization/invoke/v1/organizations/external_keys/$EXTERNAL_KEY_ID \
    -X DELETE \
    -H 'anthropic-version: 2026-10-21' \
    -H "Authorization: Bearer $(gcloud auth application-default print-access-token)"
```

### Validate External Key

**POST** `/v1/organizations/external_keys/{external_key_id}/validate`

Validate an external key config against the customer's KMS.

Anthropic performs an encrypt/decrypt roundtrip against the configured
KMS key and waits up to 30 seconds for the result. The response's `status`
field is `success` if the roundtrip succeeded, or `failure` (with a message
in `error`) if it failed or timed out.

#### Path parameters

- `external_key_id: string`

  ID of the External Key.

  maxLength: 2048

#### Headers

- `"anthropic-version": optional string`

  The version of the Claude API you want to use.

  Read more about versioning and our version history [here](https://platform.claude.com/docs/en/api/versioning?sdk=http).

#### Returns

- `type: "external_key_validation"`

  default: external_key_validation

- `error: string or null`

  Error message when `status` is `failure`. Null otherwise.

- `status: "failure" or "success"`

  `success` means the encrypt/decrypt roundtrip succeeded. `failure` means it failed or timed out; see `error`.

  - `"failure"`

  - `"success"`

#### Errors

Any method can also return the general [HTTP errors](https://platform.claude.com/docs/en/api/errors?sdk=http).

Each code below is the value of `error.details.error_code` in the response body.

- `sandbox_egress_restricted` (HTTP status 403)

  The request came from a Claude sandbox with restricted network access, and such sandboxes can't make this request. Send it from outside the sandbox, or from a sandbox with unrestricted network access.

#### Example

```bash
curl https://api.anthropic.com/v1/organizations/external_keys/$EXTERNAL_KEY_ID/validate \
    -X POST \
    -H 'Content-Length: 0' \
    -H 'anthropic-version: 2026-10-21' \
    -H "Authorization: Bearer $ANTHROPIC_API_KEY"
```

##### Response (200)

```json
{
  "error": "error",
  "status": "failure",
  "type": "external_key_validation"
}
```
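
This response is an HTTP 200 even though validation failed, so checking the HTTP status alone is not enough. A minimal sketch that inspects `status` instead; `validate_external_key`, its exit codes, and the 60-second client timeout (chosen to exceed the 30-second server wait) are assumptions.

```bash
# Hypothetical helper. Exit codes: 0 success, 1 validation failure, 2 request error.
validate_external_key() {
  # Assumed timeout: longer than the 30 seconds the server may wait on the KMS.
  body=$(curl -sS --fail --max-time 60 -X POST \
    "https://api.anthropic.com/v1/organizations/external_keys/$1/validate" \
    -H 'Content-Length: 0' \
    -H 'anthropic-version: 2026-10-21' \
    -H "Authorization: Bearer $ANTHROPIC_API_KEY") || return 2

  if printf '%s\n' "$body" | grep -Eq '"status"[[:space:]]*:[[:space:]]*"success"'; then
    return 0
  fi
  # Surface the full body, which includes the error message.
  printf '%s\n' "$body" >&2
  return 1
}
```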

#### Example (Google Cloud, Anthropic managed)

```bash
curl https://claude.googleapis.com/v1/projects/$ANTHROPIC_GOOGLE_CLOUD_PROJECT/locations/global/claudeOrganization/invoke/v1/organizations/external_keys/$EXTERNAL_KEY_ID/validate \
    -X POST \
    -H 'Content-Length: 0' \
    -H 'anthropic-version: 2026-10-21' \
    -H "Authorization: Bearer $(gcloud auth application-default print-access-token)"
```

## Organization › Federation › Issuers

### Create Federation Issuer

**POST** `/v1/organizations/federation_issuers`

**Requires an OAuth access token with the `org:admin` scope**, from `ant auth login --scope org:admin` or a workload identity federation rule; Admin API keys are not accepted. See [Manage WIF with the Admin API](https://platform.claude.com/docs/en/manage-claude/wif-admin-api?sdk=http).

Register an OIDC issuer that Anthropic will trust for workload identity
federation in your organization.

The `jwks` field controls how the issuer's signing keys are obtained and
takes one of three shapes selected by `type`:

- `discovery`: resolve keys through OIDC discovery.

- `explicit_url`: fetch keys from a fixed JWKS URL.

- `inline`: provide a static key set.

When `jwks.type` is `discovery` and no `discovery_base` is set, the issuer
URL must be publicly reachable over HTTPS so Anthropic can fetch the
discovery document. For `explicit_url` and `inline` modes, the issuer URL
is only matched against the JWT's `iss` claim and is not fetched.
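
The three shapes are easiest to compare as request bodies. A sketch under these assumptions: `issuer_body` is a hypothetical helper, the `example.com` URLs, issuer names other than `github-actions`, and the JWK values are placeholders, and inputs contain no characters that need JSON escaping.

```bash
# Hypothetical helper: print a request body from a name, an issuer URL,
# and a jwks object. Values are not JSON-escaped.
issuer_body() {
  printf '{"name":"%s","issuer_url":"%s","jwks":%s}\n' "$1" "$2" "$3"
}

# discovery: the issuer URL itself must be publicly reachable over HTTPS.
issuer_body github-actions https://token.actions.githubusercontent.com \
  '{"type":"discovery"}'

# explicit_url: keys come from the given URL (placeholder hosts).
issuer_body internal-idp https://idp.example.com \
  '{"type":"explicit_url","url":"https://keys.example.com/jwks.json"}'

# inline: no network fetch; replace the placeholder JWK with a real public key.
issuer_body offline-idp https://offline.example.com \
  '{"type":"inline","keys":[{"kty":"RSA","kid":"key-1","e":"AQAB","n":"PLACEHOLDER"}]}'
```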

#### Headers

- `"anthropic-version": optional string`

  The version of the Claude API you want to use.

  Read more about versioning and our version history [here](https://platform.claude.com/docs/en/api/versioning?sdk=http).

- `"anthropic-beta": optional array of AnthropicBeta`

  Optional header to specify the beta version(s) you want to use.

  - `string`

  - `"computer-use-2024-10-22"`

  - `"computer-use-2025-01-24"`

  - `"output-128k-2025-02-19"`

  - `"mcp-client-2025-04-04"`

  - `"mcp-client-2025-11-20"`

  - `"dev-full-thinking-2025-05-14"`

  - `"interleaved-thinking-2025-05-14"`

  - `"code-execution-2025-05-22"`

  - `"context-1m-2025-08-07"`

  - `"context-management-2025-06-27"`

  - `"model-context-window-exceeded-2025-08-26"`

  - `"fast-mode-2026-02-01"`

  - `"output-300k-2026-03-24"`

  - `"user-profiles-2026-03-24"`

  - `"user-profiles-2026-08-18"`

  - `"user-profiles-2026-09-04"`

  - `"advisor-tool-2026-03-01"`

  - `"managed-agents-2026-04-01"`

  - `"dreaming-2026-04-21"`

  - `"thinking-token-count-2026-05-13"`

  - `"server-side-fallback-2026-06-01"`

  - `"server-side-fallback-2026-07-01"`

  - `"fallback-credit-2026-06-01"`

  - `"fallback-credit-2026-07-01"`

  - `"agent-memory-2026-07-22"`

  - `"mid-conversation-tool-changes-2026-07-01"`

  - `"compact-2026-01-12"`

  - `"computer-use-2025-11-24"`

  - `"mcp-tunnels-2026-06-22"`

  - `"structured-outputs-2025-11-13"`

  - `"task-budgets-2026-03-13"`

  - `"thinking-display-updates-2026-08-18"`

  - `"mid-conversation-output-config-2026-07-01"`

  - `"thinking-binding-controls-2026-08-01"`

  - `"mid-conversation-system-clear-at-2026-08-21"`

  - `"compact-2026-09-04"`

  - `"inline-tools-2026-09-15"`

  - `"mcp-client-2026-09-15"`

  - `"ce-plugins-2026-09-01"`

  - `"spend-limit-reads-2026-09-26"`

  - `"telemetry-destinations-2026-08-11"`

  - `"webhooks-2026-10-07"`

  - `"admin-user-sign-out-2026-10-08"`

  - `"message-threads-2026-08-12"`

  - `"analytics-usage-cost-2026-08-24"`

  - `"experimental-claude-tag-2026-10-21"`

  - `"admin-ip-allowlist-2026-10-22"`

  - `"ce-claude-code-managed-settings-2026-10-06"`

  - `"ce-connectors-2026-09-16"`

  - `"ce-project-tags-2026-10-09"`

  - `"efs-2026-10-01"`

  - `"google-managed-data-controls-2026-09-01"`

  - `"mcp-client-2026-11-21"`

  - `"platform-efs-attestation-2026-11-05"`

  - `"resumption-2026-10-08"`

  - `"thinking-display-titles-2026-12-01"`

  - `"user-profiles-billing-2026-10-01"`

#### Body parameters

- `issuer_url: string`

  The `iss` claim value to match against.

  minLength: 1

- `name: string`

  Slug identifier (lowercase letters, digits, and hyphens). Unique within the organization; a duplicate name returns HTTP 409.

  minLength: 1, maxLength: 255

- `check_jti: optional boolean or null`

  Whether the jwt-bearer exchange enforces JTI single-use (replay protection) for tokens from this issuer. Defaults to true. Applies only to assertions carrying a `jti` claim; tokens without one are accepted without single-use enforcement.

- `jwks: optional BetaJWKSDiscovery or BetaJWKSExplicitURL or BetaJWKSInline`

  How signing keys are obtained. Defaults to OIDC discovery.

  - `BetaJWKSDiscovery object`

    JWKS via the issuer's OIDC discovery document.

    - `type: "discovery"`

    - `ca_cert_pem: optional string or null`

      Optional custom CA (PEM) for TLS verification of the JWKS fetch.

      maxLength: 8192

    - `discovery_base: optional string or null`

      Set when the discovery URL differs from `issuer_url`.

  - `BetaJWKSExplicitURL object`

    JWKS fetched from a fixed endpoint.

    - `type: "explicit_url"`

    - `url: string`

      JWKS endpoint.

      minLength: 1

    - `ca_cert_pem: optional string or null`

      Optional custom CA (PEM) for TLS verification of the JWKS fetch.

      maxLength: 8192

  - `BetaJWKSInline object`

    JWKS supplied directly; no network fetch.

    - `type: "inline"`

    - `keys: array of map[unknown]`

      Inline JWK objects.

      minItems: 1

- `max_jwt_lifetime_seconds: optional number or null`

  Maximum allowed iat→exp spread for assertions from this issuer (1-176400 seconds, i.e. up to 49h). Defaults to 3600 (1h). Assertions must carry both `iat` and `exp`; a missing `iat` is rejected.

  minimum: 1, maximum: 176400
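
To pick a `max_jwt_lifetime_seconds` value, compare it with `exp - iat` on a token your issuer actually emits. A minimal sketch of that check, assuming the limit is inclusive; `lifetime_ok` is a hypothetical helper and the timestamps are placeholders.

```bash
# Hypothetical helper: lifetime_ok IAT EXP [MAX_SECONDS]
# Both claims are required; the limit defaults to 3600 and is assumed inclusive.
lifetime_ok() {
  iat="$1"
  exp="$2"
  max="${3:-3600}"
  if [ -z "$iat" ] || [ -z "$exp" ]; then
    return 1
  fi
  [ $((exp - iat)) -le "$max" ]
}

# A two-hour token exceeds the default but fits a 7200-second limit.
lifetime_ok 1700000000 1700007200 || echo "too long for the default"
lifetime_ok 1700000000 1700007200 7200 && echo "fits"
```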

#### Returns

- `BetaFederationIssuer object`

  Registered external OIDC identity provider.

  Records an external IdP the organization trusts for the RFC 7523
  jwt-bearer grant. The `issuer_url` must match the JWT `iss` claim exactly.

  - `type: "federation_issuer"`

    default: federation_issuer

  - `id: string`

    Tagged ID of the federation issuer.

  - `archived_at: string or null`

    When this issuer was archived. If set, all rules referencing this issuer reject token exchange.

    format: date-time

  - `archived_by_actor_id: string or null`

    Tagged ID (`user_`/`svac_`) of the actor that archived this issuer.

  - `check_jti: boolean`

    Whether the jwt-bearer exchange enforces JTI single-use (replay protection) for tokens from this issuer. Applies only to assertions carrying a `jti` claim; tokens without one are accepted without single-use enforcement.

  - `created_at: string`

    When this issuer was created.

    format: date-time

  - `created_by_actor_id: string or null`

    Tagged ID (`user_`/`svac_`) of the actor that created this issuer.

  - `issuer_url: string`

    The `iss` claim value. Incoming JWTs must match exactly.

  - `jwks: BetaJWKSDiscovery or BetaJWKSExplicitURL or BetaJWKSInline`

    How signing keys are obtained for signature verification.

    - `BetaJWKSDiscovery object`

      JWKS via the issuer's OIDC discovery document.

      - `type: "discovery"`

      - `ca_cert_pem: optional string or null`

        Optional custom CA (PEM) for TLS verification of the JWKS fetch.

        maxLength: 8192

      - `discovery_base: optional string or null`

        Set when the discovery URL differs from `issuer_url`.

    - `BetaJWKSExplicitURL object`

      JWKS fetched from a fixed endpoint.

      - `type: "explicit_url"`

      - `url: string`

        JWKS endpoint.

        minLength: 1

      - `ca_cert_pem: optional string or null`

        Optional custom CA (PEM) for TLS verification of the JWKS fetch.

        maxLength: 8192

    - `BetaJWKSInline object`

      JWKS supplied directly; no network fetch.

      - `type: "inline"`

      - `keys: array of map[unknown]`

        Inline JWK objects.

        minItems: 1

  - `jwks_polling_disabled_at: string or null`

    If set, Anthropic's JWKS poller has paused polling for this issuer after repeated fetch failures. Re-enable by sending `jwks_polling_disabled: false` via the issuer update endpoint (POST) once the upstream JWKS endpoint is fixed. You may need a Console session for this if the issuer backs a rule with any scope other than `workspace:developer` or `workspace:inference`. See [Permissions and constraints](https://platform.claude.com/docs/en/manage-claude/wif-admin-api?sdk=http#permissions-and-constraints).

    format: date-time

  - `max_jwt_lifetime_seconds: number`

    Maximum allowed iat→exp spread for assertions from this issuer (1-176400 seconds, i.e. up to 49h). Assertions must carry both `iat` and `exp`; a missing `iat` is rejected.

  - `name: string`

    Admin-chosen slug identifier.

  - `poll_status: BetaFederationIssuerPollStatus or null`

    Live state of Anthropic's JWKS polling for this issuer. Populated on both single-issuer retrieval and list responses, including archived issuers. Typically null for inline-key issuers (which are not polled), when poll status is temporarily unavailable, or when polling has not started yet.

    - `consecutive_failures: number`

      Consecutive fetch failures since the last success.

    - `last_fetched_at: string or null`

      When the last successful fetch completed.

      format: date-time

    - `next_poll_at: string or null`

      When the next fetch is scheduled. Null if paused.

      format: date-time

  - `updated_at: string`

    When this issuer was last updated.

    format: date-time

  - `updated_by_actor_id: string or null`

    Tagged ID (`user_`/`svac_`) of the actor that last updated this issuer.
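
Re-enabling paused polling, as described under `jwks_polling_disabled_at`, might look like the following. This is a sketch: the update path is assumed to be `/v1/organizations/federation_issuers/{federation_issuer_id}`, and `resume_jwks_polling` and `ANTHROPIC_OAUTH_TOKEN` (an `org:admin` access token) are placeholder names.

```bash
# Hypothetical helper: resume JWKS polling once the upstream endpoint is fixed.
# Assumption: the update endpoint is POST on the issuer's own path.
# ANTHROPIC_OAUTH_TOKEN is a placeholder for an org:admin OAuth access token.
resume_jwks_polling() {
  curl -sS --fail -X POST \
    "https://api.anthropic.com/v1/organizations/federation_issuers/$1" \
    -H 'Content-Type: application/json' \
    -H 'anthropic-version: 2026-10-21' \
    -H "Authorization: Bearer $ANTHROPIC_OAUTH_TOKEN" \
    -d '{"jwks_polling_disabled": false}'
}
```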

#### Errors

Any method can also return the general [HTTP errors](https://platform.claude.com/docs/en/api/errors?sdk=http).

Each code below is the value of `error.details.error_code` in the response body.

- `sandbox_egress_restricted` (HTTP status 403)

  The request came from a Claude sandbox with restricted network access, and such sandboxes can't make this request. Send it from outside the sandbox, or from a sandbox with unrestricted network access.

#### Example

```bash
curl https://api.anthropic.com/v1/organizations/federation_issuers \
    -H 'Content-Type: application/json' \
    -H 'anthropic-version: 2026-10-21' \
    -H "Authorization: Bearer $ANTHROPIC_API_KEY" \
    -d '{
          "issuer_url": "https://token.actions.githubusercontent.com",
          "name": "github-actions"
        }'
```

##### Response (200)

```json
{
  "id": "fdis_01SDCCSbTxrXDpWc1phhtcfK",
  "archived_at": "2019-12-27T18:11:19.117Z",
  "archived_by_actor_id": "archived_by_actor_id",
  "check_jti": true,
  "created_at": "2024-10-30T23:58:27.427722Z",
  "created_by_actor_id": "created_by_actor_id",
  "issuer_url": "https://token.actions.githubusercontent.com",
  "jwks": {
    "type": "discovery",
    "ca_cert_pem": "ca_cert_pem",
    "discovery_base": "discovery_base"
  },
  "jwks_polling_disabled_at": "2019-12-27T18:11:19.117Z",
  "max_jwt_lifetime_seconds": 0,
  "name": "github-actions",
  "poll_status": {
    "consecutive_failures": 0,
    "last_fetched_at": "2019-12-27T18:11:19.117Z",
    "next_poll_at": "2019-12-27T18:11:19.117Z"
  },
  "type": "federation_issuer",
  "updated_at": "2024-10-30T23:58:27.427722Z",
  "updated_by_actor_id": "updated_by_actor_id"
}
```
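
Because names are unique and a duplicate returns 409, a setup script can be made safe to rerun. A minimal sketch; `ensure_issuer` and `ANTHROPIC_OAUTH_TOKEN` (an `org:admin` access token) are placeholder names.

```bash
# Hypothetical helper: create an issuer, treating a duplicate name as done.
# ANTHROPIC_OAUTH_TOKEN is a placeholder for an org:admin OAuth access token.
ensure_issuer() {
  name="$1"
  issuer_url="$2"

  # Slug rule: 1 to 255 lowercase letters, digits, or hyphens.
  if ! printf '%s\n' "$name" | LC_ALL=C grep -Eq '^[a-z0-9-]{1,255}$'; then
    echo "invalid name: $name" >&2
    return 1
  fi

  # Discard the body and keep only the HTTP status code.
  status=$(curl -sS -o /dev/null -w '%{http_code}' \
    https://api.anthropic.com/v1/organizations/federation_issuers \
    -H 'Content-Type: application/json' \
    -H 'anthropic-version: 2026-10-21' \
    -H "Authorization: Bearer $ANTHROPIC_OAUTH_TOKEN" \
    -d "{\"issuer_url\": \"$issuer_url\", \"name\": \"$name\"}") || return 1

  case "$status" in
    200) echo "created" ;;
    409) echo "already exists" ;;  # a duplicate name returns 409
    *)   echo "unexpected HTTP $status" >&2; return 1 ;;
  esac
}
```

A 409 does not confirm that the existing issuer has the same `issuer_url`, so check that separately if it matters.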

### List Federation Issuers

**GET** `/v1/organizations/federation_issuers`

**Requires an OAuth access token with the `org:admin` scope**, from `ant auth login --scope org:admin` or a workload identity federation rule; Admin API keys are not accepted. See [Manage WIF with the Admin API](https://platform.claude.com/docs/en/manage-claude/wif-admin-api?sdk=http).

List federation issuers in your organization.

Archived issuers are excluded unless `include_archived=true`.

#### Query parameters

- `include_archived: optional boolean`

  Include archived resources. Defaults to false.

  default: false

- `limit: optional number`

  Number of results per page.

  default: 20, minimum: 1, maximum: 100

- `page: optional string`

  Opaque cursor from a previous response's `next_page`.

#### Headers

- `"anthropic-version": optional string`

  The version of the Claude API you want to use.

  Read more about versioning and our version history [here](https://platform.claude.com/docs/en/api/versioning?sdk=http).

- `"anthropic-beta": optional array of AnthropicBeta`

  Optional header to specify the beta version(s) you want to use.

  - `string`

  - `"computer-use-2024-10-22"`

  - `"computer-use-2025-01-24"`

  - `"output-128k-2025-02-19"`

  - `"mcp-client-2025-04-04"`

  - `"mcp-client-2025-11-20"`

  - `"dev-full-thinking-2025-05-14"`

  - `"interleaved-thinking-2025-05-14"`

  - `"code-execution-2025-05-22"`

  - `"context-1m-2025-08-07"`

  - `"context-management-2025-06-27"`

  - `"model-context-window-exceeded-2025-08-26"`

  - `"fast-mode-2026-02-01"`

  - `"output-300k-2026-03-24"`

  - `"user-profiles-2026-03-24"`

  - `"user-profiles-2026-08-18"`

  - `"user-profiles-2026-09-04"`

  - `"advisor-tool-2026-03-01"`

  - `"managed-agents-2026-04-01"`

  - `"dreaming-2026-04-21"`

  - `"thinking-token-count-2026-05-13"`

  - `"server-side-fallback-2026-06-01"`

  - `"server-side-fallback-2026-07-01"`

  - `"fallback-credit-2026-06-01"`

  - `"fallback-credit-2026-07-01"`

  - `"agent-memory-2026-07-22"`

  - `"mid-conversation-tool-changes-2026-07-01"`

  - `"compact-2026-01-12"`

  - `"computer-use-2025-11-24"`

  - `"mcp-tunnels-2026-06-22"`

  - `"structured-outputs-2025-11-13"`

  - `"task-budgets-2026-03-13"`

  - `"thinking-display-updates-2026-08-18"`

  - `"mid-conversation-output-config-2026-07-01"`

  - `"thinking-binding-controls-2026-08-01"`

  - `"mid-conversation-system-clear-at-2026-08-21"`

  - `"compact-2026-09-04"`

  - `"inline-tools-2026-09-15"`

  - `"mcp-client-2026-09-15"`

  - `"ce-plugins-2026-09-01"`

  - `"spend-limit-reads-2026-09-26"`

  - `"telemetry-destinations-2026-08-11"`

  - `"webhooks-2026-10-07"`

  - `"admin-user-sign-out-2026-10-08"`

  - `"message-threads-2026-08-12"`

  - `"analytics-usage-cost-2026-08-24"`

  - `"experimental-claude-tag-2026-10-21"`

  - `"admin-ip-allowlist-2026-10-22"`

  - `"ce-claude-code-managed-settings-2026-10-06"`

  - `"ce-connectors-2026-09-16"`

  - `"ce-project-tags-2026-10-09"`

  - `"efs-2026-10-01"`

  - `"google-managed-data-controls-2026-09-01"`

  - `"mcp-client-2026-11-21"`

  - `"platform-efs-attestation-2026-11-05"`

  - `"resumption-2026-10-08"`

  - `"thinking-display-titles-2026-12-01"`

  - `"user-profiles-billing-2026-10-01"`

#### Returns

- `data: array of BetaFederationIssuer`

  - `type: "federation_issuer"`

    default: federation_issuer

  - `id: string`

    Tagged ID of the federation issuer.

  - `archived_at: string or null`

    When this issuer was archived. If set, all rules referencing this issuer reject token exchange.

    format: date-time

  - `archived_by_actor_id: string or null`

    Tagged ID (`user_`/`svac_`) of the actor that archived this issuer.

  - `check_jti: boolean`

    Whether the jwt-bearer exchange enforces JTI single-use (replay protection) for tokens from this issuer. Applies only to assertions carrying a `jti` claim; tokens without one are accepted without single-use enforcement.

  - `created_at: string`

    When this issuer was created.

    format: date-time

  - `created_by_actor_id: string or null`

    Tagged ID (`user_`/`svac_`) of the actor that created this issuer.

  - `issuer_url: string`

    The `iss` claim value. Incoming JWTs must match exactly.

  - `jwks: BetaJWKSDiscovery or BetaJWKSExplicitURL or BetaJWKSInline`

    How signing keys are obtained for signature verification.

    - `BetaJWKSDiscovery object`

      JWKS via the issuer's OIDC discovery document.

      - `type: "discovery"`

      - `ca_cert_pem: optional string or null`

        Optional custom CA (PEM) for TLS verification of the JWKS fetch.

        maxLength: 8192

      - `discovery_base: optional string or null`

        Set when the discovery URL differs from `issuer_url`.

    - `BetaJWKSExplicitURL object`

      JWKS fetched from a fixed endpoint.

      - `type: "explicit_url"`

      - `url: string`

        JWKS endpoint.

        minLength: 1

      - `ca_cert_pem: optional string or null`

        Optional custom CA (PEM) for TLS verification of the JWKS fetch.

        maxLength: 8192

    - `BetaJWKSInline object`

      JWKS supplied directly; no network fetch.

      - `type: "inline"`

      - `keys: array of map[unknown]`

        Inline JWK objects.

        minItems: 1

  - `jwks_polling_disabled_at: string or null`

    If set, Anthropic's JWKS poller has paused polling for this issuer after repeated fetch failures. Re-enable by sending `jwks_polling_disabled: false` via the issuer update endpoint (POST) once the upstream JWKS endpoint is fixed. You may need a Console session for this if the issuer backs a rule with any scope other than `workspace:developer` or `workspace:inference`. See [Permissions and constraints](https://platform.claude.com/docs/en/manage-claude/wif-admin-api?sdk=http#permissions-and-constraints).

    format: date-time

  - `max_jwt_lifetime_seconds: number`

    Maximum allowed iat→exp spread for assertions from this issuer (1-176400 seconds, i.e. up to 49h). Assertions must carry both `iat` and `exp`; a missing `iat` is rejected.

  - `name: string`

    Admin-chosen slug identifier.

  - `poll_status: BetaFederationIssuerPollStatus or null`

    Live state of Anthropic's JWKS polling for this issuer. Populated on both single-issuer retrieval and list responses, including archived issuers. Typically null for inline-key issuers (which are not polled), when poll status is temporarily unavailable, or when polling has not started yet.

    - `consecutive_failures: number`

      Consecutive fetch failures since the last success.

    - `last_fetched_at: string or null`

      When the last successful fetch completed.

      format: date-time

    - `next_poll_at: string or null`

      When the next fetch is scheduled. Null if paused.

      format: date-time

  - `updated_at: string`

    When this issuer was last updated.

    format: date-time

  - `updated_by_actor_id: string or null`

    Tagged ID (`user_`/`svac_`) of the actor that last updated this issuer.

- `next_page: string or null`

  Opaque cursor for the next page, or null if there are no more results.

#### Example

```bash
curl https://api.anthropic.com/v1/organizations/federation_issuers \
    -H 'anthropic-version: 2026-10-21' \
    -H "Authorization: Bearer $ANTHROPIC_API_KEY"
```

##### Response (200)

```json
{
  "data": [
    {
      "id": "fdis_01SDCCSbTxrXDpWc1phhtcfK",
      "archived_at": "2019-12-27T18:11:19.117Z",
      "archived_by_actor_id": "archived_by_actor_id",
      "check_jti": true,
      "created_at": "2024-10-30T23:58:27.427722Z",
      "created_by_actor_id": "created_by_actor_id",
      "issuer_url": "https://token.actions.githubusercontent.com",
      "jwks": {
        "type": "discovery",
        "ca_cert_pem": "ca_cert_pem",
        "discovery_base": "discovery_base"
      },
      "jwks_polling_disabled_at": "2019-12-27T18:11:19.117Z",
      "max_jwt_lifetime_seconds": 0,
      "name": "github-actions",
      "poll_status": {
        "consecutive_failures": 0,
        "last_fetched_at": "2019-12-27T18:11:19.117Z",
        "next_poll_at": "2019-12-27T18:11:19.117Z"
      },
      "type": "federation_issuer",
      "updated_at": "2024-10-30T23:58:27.427722Z",
      "updated_by_actor_id": "updated_by_actor_id"
    }
  ],
  "next_page": "next_page"
}
```
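
To read every issuer, pass each response's `next_page` back as `page` until it is null. A minimal sketch; `list_all_issuer_ids` and `ANTHROPIC_OAUTH_TOKEN` (an `org:admin` access token) are placeholder names, and the `grep`/`sed` extraction is a stand-in for a real JSON parser.

```bash
# Hypothetical helper: print every issuer ID, archived ones included.
# ANTHROPIC_OAUTH_TOKEN is a placeholder for an org:admin OAuth access token.
list_all_issuer_ids() {
  page=""
  while :; do
    # -G sends the URL-encoded pairs as query parameters on a GET request.
    set -- -G --data-urlencode limit=100 --data-urlencode include_archived=true
    if [ -n "$page" ]; then
      set -- "$@" --data-urlencode "page=$page"
    fi

    body=$(curl -sS --fail "$@" \
      https://api.anthropic.com/v1/organizations/federation_issuers \
      -H 'anthropic-version: 2026-10-21' \
      -H "Authorization: Bearer $ANTHROPIC_OAUTH_TOKEN") || return 1

    printf '%s\n' "$body" |
      grep -o '"id"[[:space:]]*:[[:space:]]*"fdis_[^"]*"' | cut -d'"' -f4

    # A null next_page does not match the quoted pattern, which ends the loop.
    page=$(printf '%s\n' "$body" |
      sed -n 's/.*"next_page"[[:space:]]*:[[:space:]]*"\([^"]*\)".*/\1/p')
    [ -n "$page" ] || break
  done
}
```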

### Get Federation Issuer

**GET** `/v1/organizations/federation_issuers/{federation_issuer_id}`

**Requires an OAuth access token with the `org:admin` scope**, from `ant auth login --scope org:admin` or a workload identity federation rule; Admin API keys are not accepted. See [Manage WIF with the Admin API](https://platform.claude.com/docs/en/manage-claude/wif-admin-api?sdk=http).

Retrieve a federation issuer by its ID (`fdis_...`).

#### Path parameters

- `federation_issuer_id: string`

  ID of the federation issuer.

#### Headers

- `"anthropic-version": optional string`

  The version of the Claude API you want to use.

  Read more about versioning and our version history [here](https://platform.claude.com/docs/en/api/versioning?sdk=http).

- `"anthropic-beta": optional array of AnthropicBeta`

  Optional header to specify the beta version(s) you want to use.

  - `string`

  - `"computer-use-2024-10-22"`

  - `"computer-use-2025-01-24"`

  - `"output-128k-2025-02-19"`

  - `"mcp-client-2025-04-04"`

  - `"mcp-client-2025-11-20"`

  - `"dev-full-thinking-2025-05-14"`

  - `"interleaved-thinking-2025-05-14"`

  - `"code-execution-2025-05-22"`

  - `"context-1m-2025-08-07"`

  - `"context-management-2025-06-27"`

  - `"model-context-window-exceeded-2025-08-26"`

  - `"fast-mode-2026-02-01"`

  - `"output-300k-2026-03-24"`

  - `"user-profiles-2026-03-24"`

  - `"user-profiles-2026-08-18"`

  - `"user-profiles-2026-09-04"`

  - `"advisor-tool-2026-03-01"`

  - `"managed-agents-2026-04-01"`

  - `"dreaming-2026-04-21"`

  - `"thinking-token-count-2026-05-13"`

  - `"server-side-fallback-2026-06-01"`

  - `"server-side-fallback-2026-07-01"`

  - `"fallback-credit-2026-06-01"`

  - `"fallback-credit-2026-07-01"`

  - `"agent-memory-2026-07-22"`

  - `"mid-conversation-tool-changes-2026-07-01"`

  - `"compact-2026-01-12"`

  - `"computer-use-2025-11-24"`

  - `"mcp-tunnels-2026-06-22"`

  - `"structured-outputs-2025-11-13"`

  - `"task-budgets-2026-03-13"`

  - `"thinking-display-updates-2026-08-18"`

  - `"mid-conversation-output-config-2026-07-01"`

  - `"thinking-binding-controls-2026-08-01"`

  - `"mid-conversation-system-clear-at-2026-08-21"`

  - `"compact-2026-09-04"`

  - `"inline-tools-2026-09-15"`

  - `"mcp-client-2026-09-15"`

  - `"ce-plugins-2026-09-01"`

  - `"spend-limit-reads-2026-09-26"`

  - `"telemetry-destinations-2026-08-11"`

  - `"webhooks-2026-10-07"`

  - `"admin-user-sign-out-2026-10-08"`

  - `"message-threads-2026-08-12"`

  - `"analytics-usage-cost-2026-08-24"`

  - `"experimental-claude-tag-2026-10-21"`

  - `"admin-ip-allowlist-2026-10-22"`

  - `"ce-claude-code-managed-settings-2026-10-06"`

  - `"ce-connectors-2026-09-16"`

  - `"ce-project-tags-2026-10-09"`

  - `"efs-2026-10-01"`

  - `"google-managed-data-controls-2026-09-01"`

  - `"mcp-client-2026-11-21"`

  - `"platform-efs-attestation-2026-11-05"`

  - `"resumption-2026-10-08"`

  - `"thinking-display-titles-2026-12-01"`

  - `"user-profiles-billing-2026-10-01"`

#### Returns

- `BetaFederationIssuer object`

  Registered external OIDC identity provider.

  Records an external IdP the organization trusts for the RFC 7523
  jwt-bearer grant. The `issuer_url` must match the JWT `iss` claim exactly.

  - `type: "federation_issuer"`

    default: federation_issuer

  - `id: string`

    Tagged ID of the federation issuer.

  - `archived_at: string or null`

    When this issuer was archived. If set, all rules referencing this issuer reject token exchange.

    format: date-time

  - `archived_by_actor_id: string or null`

    Tagged ID (`user_`/`svac_`) of the actor that archived this issuer.

  - `check_jti: boolean`

    Whether the jwt-bearer exchange enforces JTI single-use (replay protection) for tokens from this issuer. Applies only to assertions carrying a `jti` claim; tokens without one are accepted without single-use enforcement.

  - `created_at: string`

    When this issuer was created.

    format: date-time

  - `created_by_actor_id: string or null`

    Tagged ID (`user_`/`svac_`) of the actor that created this issuer.

  - `issuer_url: string`

    The `iss` claim value. Incoming JWTs must match exactly.

  - `jwks: BetaJWKSDiscovery or BetaJWKSExplicitURL or BetaJWKSInline`

    How signing keys are obtained for signature verification.

    - `BetaJWKSDiscovery object`

      JWKS via the issuer's OIDC discovery document.

      - `type: "discovery"`

      - `ca_cert_pem: optional string or null`

        Optional custom CA (PEM) for TLS verification of the JWKS fetch.

        maxLength: 8192

      - `discovery_base: optional string or null`

        Set when the discovery URL differs from `issuer_url`.

    - `BetaJWKSExplicitURL object`

      JWKS fetched from a fixed endpoint.

      - `type: "explicit_url"`

      - `url: string`

        JWKS endpoint.

        minLength: 1

      - `ca_cert_pem: optional string or null`

        Optional custom CA (PEM) for TLS verification of the JWKS fetch.

        maxLength: 8192

    - `BetaJWKSInline object`

      JWKS supplied directly; no network fetch.

      - `type: "inline"`

      - `keys: array of map[unknown]`

        Inline JWK objects.

        minItems: 1

  - `jwks_polling_disabled_at: string or null`

    If set, Anthropic's JWKS poller has paused polling for this issuer after repeated fetch failures. Re-enable by sending `jwks_polling_disabled: false` via the issuer update endpoint (POST) once the upstream JWKS endpoint is fixed. You may need a Console session for this if the issuer backs a rule with any scope other than `workspace:developer` or `workspace:inference`. See [Permissions and constraints](https://platform.claude.com/docs/en/manage-claude/wif-admin-api?sdk=http#permissions-and-constraints).

    format: date-time

  - `max_jwt_lifetime_seconds: number`

    Maximum allowed iat→exp spread for assertions from this issuer (1-176400 seconds, i.e. up to 49h). Assertions must carry both `iat` and `exp`; a missing `iat` is rejected.

  - `name: string`

    Admin-chosen slug identifier.

  - `poll_status: BetaFederationIssuerPollStatus or null`

    Live state of Anthropic's JWKS polling for this issuer. Populated on both single-issuer retrieval and list responses, including for archived issuers. Typically null for inline-key issuers (which are not polled), before polling has started, or when poll status is temporarily unavailable.

    - `consecutive_failures: number`

      Consecutive fetch failures since the last success.

    - `last_fetched_at: string or null`

      When the last successful fetch completed.

      format: date-time

    - `next_poll_at: string or null`

      When the next fetch is scheduled. Null if paused.

      format: date-time

  - `updated_at: string`

    When this issuer was last updated.

    format: date-time

  - `updated_by_actor_id: string or null`

    Tagged ID (`user_`/`svac_`) of the actor that last updated this issuer.
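
The `max_jwt_lifetime_seconds` rule can be approximated locally before attempting a token exchange. This is a minimal sketch, not the server's implementation: `check_lifetime` is a hypothetical helper, the timestamps are made-up values, and it assumes a gap exactly equal to the maximum is allowed.

```bash
# Hypothetical helper: check_lifetime MAX_SECONDS IAT EXP
# IAT and EXP are Unix timestamps; pass an empty string if a claim is absent.
check_lifetime() {
  max=$1
  iat=$2
  exp=$3
  if [ -z "$iat" ] || [ -z "$exp" ]; then
    echo "reject: iat and exp are both required"
  elif [ $((exp - iat)) -gt "$max" ]; then
    # Assumption: a gap equal to the maximum still passes.
    echo "reject: lifetime exceeds maximum"
  else
    echo "accept"
  fi
}

check_lifetime 3600 1700000000 1700000600  # accept
check_lifetime 3600 1700000000 1700007200  # reject: lifetime exceeds maximum
check_lifetime 3600 "" 1700000600          # reject: iat and exp are both required
```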

#### Example

```bash
curl https://api.anthropic.com/v1/organizations/federation_issuers/$FEDERATION_ISSUER_ID \
    -H 'anthropic-version: 2026-10-21' \
    -H "Authorization: Bearer $ANTHROPIC_API_KEY"
```

##### Response (200)

```json
{
  "id": "fdis_01SDCCSbTxrXDpWc1phhtcfK",
  "archived_at": "2019-12-27T18:11:19.117Z",
  "archived_by_actor_id": "archived_by_actor_id",
  "check_jti": true,
  "created_at": "2024-10-30T23:58:27.427722Z",
  "created_by_actor_id": "created_by_actor_id",
  "issuer_url": "https://token.actions.githubusercontent.com",
  "jwks": {
    "type": "discovery",
    "ca_cert_pem": "ca_cert_pem",
    "discovery_base": "discovery_base"
  },
  "jwks_polling_disabled_at": "2019-12-27T18:11:19.117Z",
  "max_jwt_lifetime_seconds": 0,
  "name": "github-actions",
  "poll_status": {
    "consecutive_failures": 0,
    "last_fetched_at": "2019-12-27T18:11:19.117Z",
    "next_poll_at": "2019-12-27T18:11:19.117Z"
  },
  "type": "federation_issuer",
  "updated_at": "2024-10-30T23:58:27.427722Z",
  "updated_by_actor_id": "updated_by_actor_id"
}
```

### Update Federation Issuer

**POST** `/v1/organizations/federation_issuers/{federation_issuer_id}`

**Requires an OAuth access token with the `org:admin` scope**, from `ant auth login --scope org:admin` or a workload identity federation rule; Admin API keys are not accepted. See [Manage WIF with the Admin API](https://platform.claude.com/docs/en/manage-claude/wif-admin-api?sdk=http).

Partially update a federation issuer.

Setting `jwks` replaces the entire JWKS configuration at once. Archived
issuers cannot be updated; attempting to update one returns 400. Create a
new issuer instead.

To update an issuer that backs a rule with a scope other than
`workspace:developer` or `workspace:inference`, you may need a Console
session. See [Permissions and
constraints](https://platform.claude.com/docs/en/manage-claude/wif-admin-api?sdk=http#permissions-and-constraints).
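
As a minimal sketch, the following request switches an issuer to a fixed JWKS endpoint. `replace_jwks` is a hypothetical helper, the endpoint URL is a placeholder, and `ANTHROPIC_API_KEY` is assumed to hold an `org:admin` OAuth access token.

```bash
# Hypothetical helper: replace_jwks ISSUER_ID JWKS_URL
# Assumes ANTHROPIC_API_KEY holds an org:admin OAuth access token
# and that JWKS_URL needs no JSON escaping.
replace_jwks() {
  curl "https://api.anthropic.com/v1/organizations/federation_issuers/$1" \
      -H 'Content-Type: application/json' \
      -H 'anthropic-version: 2026-10-21' \
      -H "Authorization: Bearer $ANTHROPIC_API_KEY" \
      -d "{\"jwks\": {\"type\": \"explicit_url\", \"url\": \"$2\"}}"
}

# Usage (placeholder URL):
# replace_jwks "$FEDERATION_ISSUER_ID" https://idp.example.com/keys
```

Because the whole `jwks` object is replaced, a previously configured `ca_cert_pem` likely needs to be sent again in the same request if it should still apply.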

#### Path parameters

- `federation_issuer_id: string`

  ID of the federation issuer to update.

#### Headers

- `"anthropic-version": optional string`

  The version of the Claude API you want to use.

  Read more about versioning and our version history [here](https://platform.claude.com/docs/en/api/versioning?sdk=http).

- `"anthropic-beta": optional array of AnthropicBeta`

  Optional header to specify the beta version(s) you want to use.

  - `string`

  - `"computer-use-2024-10-22"`

  - `"computer-use-2025-01-24"`

  - `"output-128k-2025-02-19"`

  - `"mcp-client-2025-04-04"`

  - `"mcp-client-2025-11-20"`

  - `"dev-full-thinking-2025-05-14"`

  - `"interleaved-thinking-2025-05-14"`

  - `"code-execution-2025-05-22"`

  - `"context-1m-2025-08-07"`

  - `"context-management-2025-06-27"`

  - `"model-context-window-exceeded-2025-08-26"`

  - `"fast-mode-2026-02-01"`

  - `"output-300k-2026-03-24"`

  - `"user-profiles-2026-03-24"`

  - `"user-profiles-2026-08-18"`

  - `"user-profiles-2026-09-04"`

  - `"advisor-tool-2026-03-01"`

  - `"managed-agents-2026-04-01"`

  - `"dreaming-2026-04-21"`

  - `"thinking-token-count-2026-05-13"`

  - `"server-side-fallback-2026-06-01"`

  - `"server-side-fallback-2026-07-01"`

  - `"fallback-credit-2026-06-01"`

  - `"fallback-credit-2026-07-01"`

  - `"agent-memory-2026-07-22"`

  - `"mid-conversation-tool-changes-2026-07-01"`

  - `"compact-2026-01-12"`

  - `"computer-use-2025-11-24"`

  - `"mcp-tunnels-2026-06-22"`

  - `"structured-outputs-2025-11-13"`

  - `"task-budgets-2026-03-13"`

  - `"thinking-display-updates-2026-08-18"`

  - `"mid-conversation-output-config-2026-07-01"`

  - `"thinking-binding-controls-2026-08-01"`

  - `"mid-conversation-system-clear-at-2026-08-21"`

  - `"compact-2026-09-04"`

  - `"inline-tools-2026-09-15"`

  - `"mcp-client-2026-09-15"`

  - `"ce-plugins-2026-09-01"`

  - `"spend-limit-reads-2026-09-26"`

  - `"telemetry-destinations-2026-08-11"`

  - `"webhooks-2026-10-07"`

  - `"admin-user-sign-out-2026-10-08"`

  - `"message-threads-2026-08-12"`

  - `"analytics-usage-cost-2026-08-24"`

  - `"experimental-claude-tag-2026-10-21"`

  - `"admin-ip-allowlist-2026-10-22"`

  - `"ce-claude-code-managed-settings-2026-10-06"`

  - `"ce-connectors-2026-09-16"`

  - `"ce-project-tags-2026-10-09"`

  - `"efs-2026-10-01"`

  - `"google-managed-data-controls-2026-09-01"`

  - `"mcp-client-2026-11-21"`

  - `"platform-efs-attestation-2026-11-05"`

  - `"resumption-2026-10-08"`

  - `"thinking-display-titles-2026-12-01"`

  - `"user-profiles-billing-2026-10-01"`

#### Body parameters

- `check_jti: optional boolean or null`

  Whether the jwt-bearer exchange enforces JTI single-use (replay protection) for tokens from this issuer. Applies only to assertions carrying a `jti` claim; tokens without one are accepted without single-use enforcement.

- `issuer_url: optional string or null`

  Replaces the `iss` claim value to match against. For discovery-mode issuers without a `discovery_base`, this is also the URL Anthropic fetches the OIDC discovery document and signing keys from, so changing it repoints the JWKS source. Changing the issuer URL to a well-known shared platform is rejected while any live rule under this issuer would not constrain tenant identity.

  minLength: 1

- `jwks: optional BetaJWKSDiscovery or BetaJWKSExplicitURL or BetaJWKSInline or null`

  Replaces the entire JWKS configuration.

  - `BetaJWKSDiscovery object`

    JWKS via the issuer's OIDC discovery document.

    - `type: "discovery"`

    - `ca_cert_pem: optional string or null`

      Optional custom CA (PEM) for TLS verification of the JWKS fetch.

      maxLength: 8192

    - `discovery_base: optional string or null`

      Set when the discovery URL differs from `issuer_url`.

  - `BetaJWKSExplicitURL object`

    JWKS fetched from a fixed endpoint.

    - `type: "explicit_url"`

    - `url: string`

      JWKS endpoint.

      minLength: 1

    - `ca_cert_pem: optional string or null`

      Optional custom CA (PEM) for TLS verification of the JWKS fetch.

      maxLength: 8192

  - `BetaJWKSInline object`

    JWKS supplied directly; no network fetch.

    - `type: "inline"`

    - `keys: array of map[unknown]`

      Inline JWK objects.

      minItems: 1

- `jwks_polling_disabled: optional boolean or null`

  Send `false` to re-enable polling after the system has paused it. Polling is only ever paused automatically, so sending `true` is rejected.

- `max_jwt_lifetime_seconds: optional number or null`

  Maximum allowed iat→exp spread for assertions from this issuer (1-176400 seconds, i.e. up to 49h). Assertions must carry both `iat` and `exp`; a missing `iat` is rejected.

  minimum: 1, maximum: 176400

- `name: optional string or null`

  Replaces the slug identifier (lowercase, digits, hyphens). Unique within the organization; a duplicate name returns 409.

  minLength: 1, maxLength: 255
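
Since the update is partial, re-enabling paused JWKS polling should only need the `jwks_polling_disabled` field. A minimal sketch, assuming the upstream JWKS endpoint is already fixed and `ANTHROPIC_API_KEY` holds an `org:admin` OAuth access token (`resume_jwks_polling` is a hypothetical helper name):

```bash
# Hypothetical helper: resume_jwks_polling ISSUER_ID
# Assumes ANTHROPIC_API_KEY holds an org:admin OAuth access token.
resume_jwks_polling() {
  # Only false is accepted for this field; true is rejected.
  curl "https://api.anthropic.com/v1/organizations/federation_issuers/$1" \
      -H 'Content-Type: application/json' \
      -H 'anthropic-version: 2026-10-21' \
      -H "Authorization: Bearer $ANTHROPIC_API_KEY" \
      -d '{"jwks_polling_disabled": false}'
}

# Usage:
# resume_jwks_polling "$FEDERATION_ISSUER_ID"
```

The returned `jwks_polling_disabled_at` and `poll_status.next_poll_at` fields are reasonable places to check whether polling has resumed.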

#### Returns

- `BetaFederationIssuer object`

  Registered external OIDC identity provider.

  Records an external IdP the organization trusts for the RFC 7523
  jwt-bearer grant. The `issuer_url` must match the JWT `iss` claim exactly.

  - `type: "federation_issuer"`

    default: federation_issuer

  - `id: string`

    Tagged ID of the federation issuer.

  - `archived_at: string or null`

    If set, all rules referencing this issuer reject token exchange.

    format: date-time

  - `archived_by_actor_id: string or null`

    Tagged ID (`user_`/`svac_`) of the actor that archived this issuer.

  - `check_jti: boolean`

    Whether the jwt-bearer exchange enforces JTI single-use (replay protection) for tokens from this issuer. Applies only to assertions carrying a `jti` claim; tokens without one are accepted without single-use enforcement.

  - `created_at: string`

    When this issuer was created.

    format: date-time

  - `created_by_actor_id: string or null`

    Tagged ID (`user_`/`svac_`) of the actor that created this issuer.

  - `issuer_url: string`

    The expected `iss` claim value. The `iss` claim of an incoming JWT must match it exactly.

  - `jwks: BetaJWKSDiscovery or BetaJWKSExplicitURL or BetaJWKSInline`

    How signing keys are obtained for signature verification.

    - `BetaJWKSDiscovery object`

      JWKS via the issuer's OIDC discovery document.

      - `type: "discovery"`

      - `ca_cert_pem: optional string or null`

        Optional custom CA (PEM) for TLS verification of the JWKS fetch.

        maxLength: 8192

      - `discovery_base: optional string or null`

        Set when the discovery URL differs from `issuer_url`.

    - `BetaJWKSExplicitURL object`

      JWKS fetched from a fixed endpoint.

      - `type: "explicit_url"`

      - `url: string`

        JWKS endpoint.

        minLength: 1

      - `ca_cert_pem: optional string or null`

        Optional custom CA (PEM) for TLS verification of the JWKS fetch.

        maxLength: 8192

    - `BetaJWKSInline object`

      JWKS supplied directly; no network fetch.

      - `type: "inline"`

      - `keys: array of map[unknown]`

        Inline JWK objects.

        minItems: 1

  - `jwks_polling_disabled_at: string or null`

    If set, Anthropic's JWKS poller has paused polling for this issuer after repeated fetch failures. Re-enable by sending `jwks_polling_disabled: false` via the issuer update endpoint (POST) once the upstream JWKS endpoint is fixed. You may need a Console session for this if the issuer backs a rule with any scope other than `workspace:developer` or `workspace:inference`. See [Permissions and constraints](https://platform.claude.com/docs/en/manage-claude/wif-admin-api?sdk=http#permissions-and-constraints).

    format: date-time

  - `max_jwt_lifetime_seconds: number`

    Maximum allowed iat→exp spread for assertions from this issuer (1-176400 seconds, i.e. up to 49h). Assertions must carry both `iat` and `exp`; a missing `iat` is rejected.

  - `name: string`

    Admin-chosen slug identifier.

  - `poll_status: BetaFederationIssuerPollStatus or null`

    Live state of Anthropic's JWKS polling for this issuer. Populated on both single-issuer retrieval and list responses, including for archived issuers. Typically null for inline-key issuers (which are not polled), before polling has started, or when poll status is temporarily unavailable.

    - `consecutive_failures: number`

      Consecutive fetch failures since the last success.

    - `last_fetched_at: string or null`

      When the last successful fetch completed.

      format: date-time

    - `next_poll_at: string or null`

      When the next fetch is scheduled. Null if paused.

      format: date-time

  - `updated_at: string`

    When this issuer was last updated.

    format: date-time

  - `updated_by_actor_id: string or null`

    Tagged ID (`user_`/`svac_`) of the actor that last updated this issuer.
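
The effect of `check_jti: true` can be illustrated with a small in-memory model. This sketch only mirrors the documented behavior and is not how the service stores identifiers: `allow_jti` is a hypothetical helper, the `jti` value is made up, and values are assumed to contain no spaces.

```bash
# Space-delimited list of jti values seen so far (illustrative only).
seen=" "

# Hypothetical helper: allow_jti JTI (empty string if the claim is absent).
# Returns 0 to accept the assertion, 1 to reject it as a replay.
allow_jti() {
  if [ -z "$1" ]; then
    return 0  # no jti claim: single-use is not enforced
  fi
  case $seen in
    *" $1 "*) return 1 ;;  # already used once
  esac
  seen="$seen$1 "  # assumption: jti values contain no spaces
}

allow_jti abc-123 && echo "accept"  # accept
allow_jti abc-123 || echo "reject"  # reject
allow_jti "" && echo "accept"       # accept
```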

#### Errors

Any method can also return the general [HTTP errors](https://platform.claude.com/docs/en/api/errors?sdk=http).

Each code below is the value of `error.details.error_code` in the response body.

- `sandbox_egress_restricted` (HTTP status 403)

  The request came from a Claude sandbox with restricted network access, and such sandboxes cannot make this request. Send it from outside the sandbox, or from a sandbox with unrestricted network access.
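
One way to detect this error in a script is to check both the HTTP status and the error code. In this sketch, `update_issuer` is a hypothetical helper, `ANTHROPIC_API_KEY` is assumed to hold an `org:admin` OAuth access token, and a simple `grep` stands in for a proper JSON parser.

```bash
# Hypothetical helper: update_issuer ISSUER_ID JSON_BODY
# Assumes ANTHROPIC_API_KEY holds an org:admin OAuth access token.
update_issuer() {
  # -w appends the HTTP status code on its own final line.
  response=$(curl -sS -w '\n%{http_code}' \
      "https://api.anthropic.com/v1/organizations/federation_issuers/$1" \
      -H 'Content-Type: application/json' \
      -H 'anthropic-version: 2026-10-21' \
      -H "Authorization: Bearer $ANTHROPIC_API_KEY" \
      -d "$2")
  http_status=$(printf '%s\n' "$response" | tail -n 1)
  body=$(printf '%s\n' "$response" | sed '$d')

  # Text match on error_code; a JSON parser would be more robust.
  if [ "$http_status" = "403" ] &&
      printf '%s\n' "$body" | grep -q '"error_code": *"sandbox_egress_restricted"'; then
    echo "Blocked: retry from outside the restricted sandbox." >&2
    return 1
  fi
  # Any other response body (success or another error) is printed as-is.
  printf '%s\n' "$body"
}

# Usage:
# update_issuer "$FEDERATION_ISSUER_ID" '{"check_jti": true}'
```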

#### Example

```bash
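# The bearer value must be an OAuth access token with the org:admin scope;
# Admin API keys are not accepted.
curl https://api.anthropic.com/v1/organizations/federation_issuers/$FEDERATION_ISSUER_ID \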
    -H 'Content-Type: application/json' \
    -H 'anthropic-version: 2026-10-21' \
    -H "Authorization: Bearer $ANTHROPIC_API_KEY" \
    -d '{}'
```

##### Response (200)

```json
{
  "id": "fdis_01SDCCSbTxrXDpWc1phhtcfK",
  "archived_at": "2019-12-27T18:11:19.117Z",
  "archived_by_actor_id": "archived_by_actor_id",
  "check_jti": true,
  "created_at": "2024-10-30T23:58:27.427722Z",
  "created_by_actor_id": "created_by_actor_id",
  "issuer_url": "https://token.actions.githubusercontent.com",
  "jwks": {
    "type": "discovery",
    "ca_cert_pem": "ca_cert_pem",
    "discovery_base": "discovery_base"
  },
  "jwks_polling_disabled_at": "2019-12-27T18:11:19.117Z",
  "max_jwt_lifetime_seconds": 0,
  "name": "github-actions",
  "poll_status": {
    "consecutive_failures": 0,
    "last_fetched_at": "2019-12-27T18:11:19.117Z",
    "next_poll_at": "2019-12-27T18:11:19.117Z"
  },
  "type": "federation_issuer",
  "updated_at": "2024-10-30T23:58:27.427722Z",
  "updated_by_actor_id": "updated_by_actor_id"
}
```

### Archive Federation Issuer

**POST** `/v1/organizations/federation_issuers/{federation_issuer_id}/archive`

**Requires an OAuth access token with the `org:admin` scope**, from `ant auth login --scope org:admin` or a workload identity federation rule; Admin API keys are not accepted. See [Manage WIF with the Admin API](https://platform.claude.com/docs/en/manage-claude/wif-admin-api?sdk=http).

Archive a federation issuer.

This operation is idempotent: re-archiving returns the issuer with its
original `archived_at`. The request is rejected with 400 if any live
(non-archived) federation rule still references the issuer, so archive
those rules first. A rule's issuer cannot be changed; to keep a rule,
recreate it against another issuer.
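
Because archiving is idempotent, a cleanup script can call it without first checking `archived_at`. A minimal sketch, assuming `ANTHROPIC_API_KEY` holds an `org:admin` OAuth access token and treating a 400 as a probable sign of live rules (`archive_issuer` is a hypothetical helper name):

```bash
# Hypothetical helper: archive_issuer ISSUER_ID
# Assumes ANTHROPIC_API_KEY holds an org:admin OAuth access token.
archive_issuer() {
  # Discard the body and keep only the HTTP status code.
  http_status=$(curl -sS -o /dev/null -w '%{http_code}' \
      "https://api.anthropic.com/v1/organizations/federation_issuers/$1/archive" \
      -X POST \
      -H 'Content-Length: 0' \
      -H 'anthropic-version: 2026-10-21' \
      -H "Authorization: Bearer $ANTHROPIC_API_KEY")
  case $http_status in
    200) echo "archived" ;;  # also returned when already archived
    400) # Assumption: live rules are the cause; other 400s are possible.
         echo "rejected: check for live rules referencing this issuer" >&2
         return 1 ;;
    *)   echo "unexpected status: $http_status" >&2
         return 1 ;;
  esac
}

# Usage:
# archive_issuer "$FEDERATION_ISSUER_ID"
```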

#### Path parameters

- `federation_issuer_id: string`

  ID of the federation issuer to archive.

#### Headers

- `"anthropic-version": optional string`

  The version of the Claude API you want to use.

  Read more about versioning and our version history [here](https://platform.claude.com/docs/en/api/versioning?sdk=http).

- `"anthropic-beta": optional array of AnthropicBeta`

  Optional header to specify the beta version(s) you want to use.

  - `string`

  - `"computer-use-2024-10-22"`

  - `"computer-use-2025-01-24"`

  - `"output-128k-2025-02-19"`

  - `"mcp-client-2025-04-04"`

  - `"mcp-client-2025-11-20"`

  - `"dev-full-thinking-2025-05-14"`

  - `"interleaved-thinking-2025-05-14"`

  - `"code-execution-2025-05-22"`

  - `"context-1m-2025-08-07"`

  - `"context-management-2025-06-27"`

  - `"model-context-window-exceeded-2025-08-26"`

  - `"fast-mode-2026-02-01"`

  - `"output-300k-2026-03-24"`

  - `"user-profiles-2026-03-24"`

  - `"user-profiles-2026-08-18"`

  - `"user-profiles-2026-09-04"`

  - `"advisor-tool-2026-03-01"`

  - `"managed-agents-2026-04-01"`

  - `"dreaming-2026-04-21"`

  - `"thinking-token-count-2026-05-13"`

  - `"server-side-fallback-2026-06-01"`

  - `"server-side-fallback-2026-07-01"`

  - `"fallback-credit-2026-06-01"`

  - `"fallback-credit-2026-07-01"`

  - `"agent-memory-2026-07-22"`

  - `"mid-conversation-tool-changes-2026-07-01"`

  - `"compact-2026-01-12"`

  - `"computer-use-2025-11-24"`

  - `"mcp-tunnels-2026-06-22"`

  - `"structured-outputs-2025-11-13"`

  - `"task-budgets-2026-03-13"`

  - `"thinking-display-updates-2026-08-18"`

  - `"mid-conversation-output-config-2026-07-01"`

  - `"thinking-binding-controls-2026-08-01"`

  - `"mid-conversation-system-clear-at-2026-08-21"`

  - `"compact-2026-09-04"`

  - `"inline-tools-2026-09-15"`

  - `"mcp-client-2026-09-15"`

  - `"ce-plugins-2026-09-01"`

  - `"spend-limit-reads-2026-09-26"`

  - `"telemetry-destinations-2026-08-11"`

  - `"webhooks-2026-10-07"`

  - `"admin-user-sign-out-2026-10-08"`

  - `"message-threads-2026-08-12"`

  - `"analytics-usage-cost-2026-08-24"`

  - `"experimental-claude-tag-2026-10-21"`

  - `"admin-ip-allowlist-2026-10-22"`

  - `"ce-claude-code-managed-settings-2026-10-06"`

  - `"ce-connectors-2026-09-16"`

  - `"ce-project-tags-2026-10-09"`

  - `"efs-2026-10-01"`

  - `"google-managed-data-controls-2026-09-01"`

  - `"mcp-client-2026-11-21"`

  - `"platform-efs-attestation-2026-11-05"`

  - `"resumption-2026-10-08"`

  - `"thinking-display-titles-2026-12-01"`

  - `"user-profiles-billing-2026-10-01"`

#### Returns

- `BetaFederationIssuer object`

  Registered external OIDC identity provider.

  Records an external IdP the organization trusts for the RFC 7523
  jwt-bearer grant. The `issuer_url` must match the JWT `iss` claim exactly.

  - `type: "federation_issuer"`

    default: federation_issuer

  - `id: string`

    Tagged ID of the federation issuer.

  - `archived_at: string or null`

    If set, all rules referencing this issuer reject token exchange.

    format: date-time

  - `archived_by_actor_id: string or null`

    Tagged ID (`user_`/`svac_`) of the actor that archived this issuer.

  - `check_jti: boolean`

    Whether the jwt-bearer exchange enforces JTI single-use (replay protection) for tokens from this issuer. Applies only to assertions carrying a `jti` claim; tokens without one are accepted without single-use enforcement.

  - `created_at: string`

    When this issuer was created.

    format: date-time

  - `created_by_actor_id: string or null`

    Tagged ID (`user_`/`svac_`) of the actor that created this issuer.

  - `issuer_url: string`

    The expected `iss` claim value. The `iss` claim of an incoming JWT must match it exactly.

  - `jwks: BetaJWKSDiscovery or BetaJWKSExplicitURL or BetaJWKSInline`

    How signing keys are obtained for signature verification.

    - `BetaJWKSDiscovery object`

      JWKS via the issuer's OIDC discovery document.

      - `type: "discovery"`

      - `ca_cert_pem: optional string or null`

        Optional custom CA (PEM) for TLS verification of the JWKS fetch.

        maxLength: 8192

      - `discovery_base: optional string or null`

        Set when the discovery URL differs from `issuer_url`.

    - `BetaJWKSExplicitURL object`

      JWKS fetched from a fixed endpoint.

      - `type: "explicit_url"`

      - `url: string`

        JWKS endpoint.

        minLength: 1

      - `ca_cert_pem: optional string or null`

        Optional custom CA (PEM) for TLS verification of the JWKS fetch.

        maxLength: 8192

    - `BetaJWKSInline object`

      JWKS supplied directly; no network fetch.

      - `type: "inline"`

      - `keys: array of map[unknown]`

        Inline JWK objects.

        minItems: 1

  - `jwks_polling_disabled_at: string or null`

    If set, Anthropic's JWKS poller has paused polling for this issuer after repeated fetch failures. Re-enable by sending `jwks_polling_disabled: false` via the issuer update endpoint (POST) once the upstream JWKS endpoint is fixed. You may need a Console session for this if the issuer backs a rule with any scope other than `workspace:developer` or `workspace:inference`. See [Permissions and constraints](https://platform.claude.com/docs/en/manage-claude/wif-admin-api?sdk=http#permissions-and-constraints).

    format: date-time

  - `max_jwt_lifetime_seconds: number`

    Maximum allowed iat→exp spread for assertions from this issuer (1-176400 seconds, i.e. up to 49h). Assertions must carry both `iat` and `exp`; a missing `iat` is rejected.

  - `name: string`

    Admin-chosen slug identifier.

  - `poll_status: BetaFederationIssuerPollStatus or null`

    Live state of Anthropic's JWKS polling for this issuer. Populated on both single-issuer retrieval and list responses, including for archived issuers. Typically null for inline-key issuers (which are not polled), before polling has started, or when poll status is temporarily unavailable.

    - `consecutive_failures: number`

      Consecutive fetch failures since the last success.

    - `last_fetched_at: string or null`

      When the last successful fetch completed.

      format: date-time

    - `next_poll_at: string or null`

      When the next fetch is scheduled. Null if paused.

      format: date-time

  - `updated_at: string`

    When this issuer was last updated.

    format: date-time

  - `updated_by_actor_id: string or null`

    Tagged ID (`user_`/`svac_`) of the actor that last updated this issuer.

#### Errors

Any method can also return the general [HTTP errors](https://platform.claude.com/docs/en/api/errors?sdk=http).

Each code below is the value of `error.details.error_code` in the response body.

- `sandbox_egress_restricted` (HTTP status 403)

  The request came from a Claude sandbox with restricted network access, and such sandboxes cannot make this request. Send it from outside the sandbox, or from a sandbox with unrestricted network access.

#### Example

```bash
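# The bearer value must be an OAuth access token with the org:admin scope;
# Admin API keys are not accepted.
curl https://api.anthropic.com/v1/organizations/federation_issuers/$FEDERATION_ISSUER_ID/archive \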
    -X POST \
    -H 'Content-Length: 0' \
    -H 'anthropic-version: 2026-10-21' \
    -H "Authorization: Bearer $ANTHROPIC_API_KEY"
```

##### Response (200)

```json
{
  "id": "fdis_01SDCCSbTxrXDpWc1phhtcfK",
  "archived_at": "2019-12-27T18:11:19.117Z",
  "archived_by_actor_id": "archived_by_actor_id",
  "check_jti": true,
  "created_at": "2024-10-30T23:58:27.427722Z",
  "created_by_actor_id": "created_by_actor_id",
  "issuer_url": "https://token.actions.githubusercontent.com",
  "jwks": {
    "type": "discovery",
    "ca_cert_pem": "ca_cert_pem",
    "discovery_base": "discovery_base"
  },
  "jwks_polling_disabled_at": "2019-12-27T18:11:19.117Z",
  "max_jwt_lifetime_seconds": 0,
  "name": "github-actions",
  "poll_status": {
    "consecutive_failures": 0,
    "last_fetched_at": "2019-12-27T18:11:19.117Z",
    "next_poll_at": "2019-12-27T18:11:19.117Z"
  },
  "type": "federation_issuer",
  "updated_at": "2024-10-30T23:58:27.427722Z",
  "updated_by_actor_id": "updated_by_actor_id"
}
```

## Organization › Federation › Rules

### Create Federation Rule

**POST** `/v1/organizations/federation_rules`

**Requires an OAuth access token with the `org:admin` scope**, from `ant auth login --scope org:admin` or a workload identity federation rule; Admin API keys are not accepted. See [Manage WIF with the Admin API](https://platform.claude.com/docs/en/manage-claude/wif-admin-api?sdk=http).

Create a federation rule owned by your organization.

The referenced issuer and the target service account must already exist
in the same organization; invalid references are rejected with a 400
error. The workspace reference is also validated.

Workspace membership is not checked at rule creation. Instead, token
exchange resolves a single enabled workspace per call and is rejected
unless the target service account is a member of that workspace (it is
implicitly a member of the default workspace).

Rules on well-known shared issuers (GitHub Actions, GitLab, Buildkite,
Terraform Cloud, Google) must constrain tenant identity via an
identity-bearing claim, a tenant-pinning subject prefix (such as
`repo:YOUR_ORG/...`), or a CEL condition referencing one of those
identity claims (e.g. `claims.repository_owner`).

With an OAuth token, you can manage rules whose `oauth_scope` is
`workspace:developer` or `workspace:inference`. For other scopes, you may
need a Console session. See [Permissions and
constraints](https://platform.claude.com/docs/en/manage-claude/wif-admin-api?sdk=http#permissions-and-constraints).
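
As a sketch of a tenant-pinned rule, the following request limits a GitHub Actions issuer to one branch of one repository. The helper name `create_github_rule`, the rule name `deploy-main`, and `my-org/my-repo` are hypothetical, and `ANTHROPIC_API_KEY` is assumed to hold an `org:admin` OAuth access token.

```bash
# Hypothetical helper: create_github_rule ISSUER_ID SERVICE_ACCOUNT_ID WORKSPACE_ID
# Assumes ANTHROPIC_API_KEY holds an org:admin OAuth access token.
# The rule name and repository below are placeholders.
create_github_rule() {
  # -d @- reads the JSON body from the here-document on stdin.
  curl https://api.anthropic.com/v1/organizations/federation_rules \
      -H 'Content-Type: application/json' \
      -H 'anthropic-version: 2026-10-21' \
      -H "Authorization: Bearer $ANTHROPIC_API_KEY" \
      -d @- <<EOF
{
  "name": "deploy-main",
  "issuer_id": "$1",
  "match": {"subject_prefix": "repo:my-org/my-repo:ref:refs/heads/main"},
  "oauth_scope": "workspace:inference",
  "target": {"type": "service_account", "service_account_id": "$2"},
  "workspace_id": "$3"
}
EOF
}

# Usage:
# create_github_rule "$FEDERATION_ISSUER_ID" "$SERVICE_ACCOUNT_ID" "$WORKSPACE_ID"
```

To cover every repository of one owner instead, a CEL `condition` such as `claims.repository_owner == 'my-org'` should also satisfy the tenant constraint.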

#### Headers

- `"anthropic-version": optional string`

  The version of the Claude API you want to use.

  Read more about versioning and our version history [here](https://platform.claude.com/docs/en/api/versioning?sdk=http).

- `"anthropic-beta": optional array of AnthropicBeta`

  Optional header to specify the beta version(s) you want to use.

  - `string`

  - `"computer-use-2024-10-22"`

  - `"computer-use-2025-01-24"`

  - `"output-128k-2025-02-19"`

  - `"mcp-client-2025-04-04"`

  - `"mcp-client-2025-11-20"`

  - `"dev-full-thinking-2025-05-14"`

  - `"interleaved-thinking-2025-05-14"`

  - `"code-execution-2025-05-22"`

  - `"context-1m-2025-08-07"`

  - `"context-management-2025-06-27"`

  - `"model-context-window-exceeded-2025-08-26"`

  - `"fast-mode-2026-02-01"`

  - `"output-300k-2026-03-24"`

  - `"user-profiles-2026-03-24"`

  - `"user-profiles-2026-08-18"`

  - `"user-profiles-2026-09-04"`

  - `"advisor-tool-2026-03-01"`

  - `"managed-agents-2026-04-01"`

  - `"dreaming-2026-04-21"`

  - `"thinking-token-count-2026-05-13"`

  - `"server-side-fallback-2026-06-01"`

  - `"server-side-fallback-2026-07-01"`

  - `"fallback-credit-2026-06-01"`

  - `"fallback-credit-2026-07-01"`

  - `"agent-memory-2026-07-22"`

  - `"mid-conversation-tool-changes-2026-07-01"`

  - `"compact-2026-01-12"`

  - `"computer-use-2025-11-24"`

  - `"mcp-tunnels-2026-06-22"`

  - `"structured-outputs-2025-11-13"`

  - `"task-budgets-2026-03-13"`

  - `"thinking-display-updates-2026-08-18"`

  - `"mid-conversation-output-config-2026-07-01"`

  - `"thinking-binding-controls-2026-08-01"`

  - `"mid-conversation-system-clear-at-2026-08-21"`

  - `"compact-2026-09-04"`

  - `"inline-tools-2026-09-15"`

  - `"mcp-client-2026-09-15"`

  - `"ce-plugins-2026-09-01"`

  - `"spend-limit-reads-2026-09-26"`

  - `"telemetry-destinations-2026-08-11"`

  - `"webhooks-2026-10-07"`

  - `"admin-user-sign-out-2026-10-08"`

  - `"message-threads-2026-08-12"`

  - `"analytics-usage-cost-2026-08-24"`

  - `"experimental-claude-tag-2026-10-21"`

  - `"admin-ip-allowlist-2026-10-22"`

  - `"ce-claude-code-managed-settings-2026-10-06"`

  - `"ce-connectors-2026-09-16"`

  - `"ce-project-tags-2026-10-09"`

  - `"efs-2026-10-01"`

  - `"google-managed-data-controls-2026-09-01"`

  - `"mcp-client-2026-11-21"`

  - `"platform-efs-attestation-2026-11-05"`

  - `"resumption-2026-10-08"`

  - `"thinking-display-titles-2026-12-01"`

  - `"user-profiles-billing-2026-10-01"`

#### Body parameters

- `issuer_id: string`

  Tagged ID of the federation issuer.

- `match: BetaFederationRuleMatch`

  Conditions the verified JWT must satisfy for this rule to apply. At least one of `subject_prefix` (other than a wildcard-only value like `*`), `claims`, or `condition` is required; `audience` alone is not sufficient, and neither is an `iss` entry in `claims` that equals the issuer's own `issuer_url`.

  - `audience: optional string or null`

    Exact match against the `aud` claim (any element if array). When omitted, the JWT's `aud` must still equal Anthropic's expected audience for the issuer; setting this field overrides that default.

    maxLength: 1024

  - `claims: optional map[string] or null`

    Exact-match `{claim: value}` pairs against top-level claims. Only string-valued claims can be matched; use `condition` for non-string claims.

  - `condition: optional string or null`

    CEL expression over claims for logic the structural fields can't express. Must evaluate to a boolean and may reference only the `claims` variable; a constant-true expression (such as `true`) is rejected with 400.

    maxLength: 4096

  - `subject_prefix: optional string or null`

    Matched against the verified JWT's `sub` claim. Exact match unless the value ends with `*`, in which case it is a prefix match. Example: `repo:my-org/my-repo:ref:refs/heads/main`.

    maxLength: 1024

- `name: string`

  Slug identifier (lowercase, digits, hyphens). Unique within the organization; a duplicate name returns 409.

  minLength: 1, maxLength: 255

- `oauth_scope: string`

  Space-separated OAuth scopes. With an OAuth token, you can set `workspace:developer` or `workspace:inference`. To set other scopes, such as `org:admin`, you may need a Console session. See [Permissions and constraints](https://platform.claude.com/docs/en/manage-claude/wif-admin-api?sdk=http#permissions-and-constraints).

  minLength: 1

- `target: BetaServiceAccountTarget`

  Identity that tokens minted via this rule act as. Currently always a `service_account` target.

  - `type: "service_account"`

  - `service_account_id: string`

    Tagged ID of the service account to mint tokens for.

  - `service_account_name: optional string or null`

    Service account's display name at read time. Ignored on writes.

- `applies_to_all_workspaces: optional boolean`

  When true, enables this rule for every workspace in the organization (including workspaces created later).

- `attributes: optional map[string] or null`

  CEL expressions `{name: expr}` extracting named values from claims. Not yet supported; any non-empty value is rejected with 400.

- `description: optional string or null`

  Optional free-text description.

  maxLength: 2000

- `token_lifetime_seconds: optional number`

  Lifetime in seconds for access tokens minted via this rule (60-86400). Defaults to 3600 (1h). Minted tokens are capped at `max(60, min(this value, 2 × remaining assertion validity))` seconds.

  minimum: 60, maximum: 86400

- `workspace_id: optional string or null`

  Tagged ID of the workspace to enable this rule for. Required unless `applies_to_all_workspaces` is true. Additional workspaces can be added via the `/federation_rules/{federation_rule_id}/workspaces` sub-resource.
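
The `subject_prefix` matching rule and the `token_lifetime_seconds` cap can both be modeled locally. This sketch follows the field descriptions and is not the server's implementation; `subject_matches`, `minted_lifetime`, and the sample values are hypothetical.

```bash
# Hypothetical helper: subject_matches SUBJECT_PREFIX SUB
# Prefix match when the value ends with *, exact match otherwise.
subject_matches() {
  case $1 in
    *'*')
      prefix=${1%?}  # drop the trailing *
      case $2 in
        "$prefix"*) return 0 ;;
        *) return 1 ;;
      esac
      ;;
    *) [ "$1" = "$2" ] ;;
  esac
}

# Hypothetical helper: minted_lifetime TOKEN_LIFETIME_SECONDS REMAINING_SECONDS
# Computes max(60, min(lifetime, 2 * remaining assertion validity)).
minted_lifetime() {
  cap=$((2 * $2))
  if [ "$1" -lt "$cap" ]; then cap=$1; fi
  if [ "$cap" -lt 60 ]; then cap=60; fi
  echo "$cap"
}

subject_matches 'repo:my-org/*' 'repo:my-org/my-repo:ref:refs/heads/main' && echo "match"  # match
minted_lifetime 3600 7200  # 3600
minted_lifetime 3600 300   # 600
minted_lifetime 3600 10    # 60
```

In other words, an assertion with 5 minutes of validity left yields a token capped at 10 minutes, even when the rule allows 1 hour.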

#### Returns

- `BetaFederationRule object`

  Authorization rule binding an external OIDC identity to Anthropic.

  Evaluates the match conditions and mints an OAuth access token for the
  resolved target. The token is scoped to a single workspace where the rule
  is enabled; when the rule is enabled for more than one, the caller chooses
  the workspace at exchange time. For rules enabled via `workspace_ids` or
  `applies_to_all_workspaces`, the target service account must be a member
  of that workspace (it is implicitly a member of the default workspace).
  Rules carrying only the legacy `workspace_id` binding do not enforce
  this membership check.

  - `type: "federation_rule"`

    default: federation_rule

  - `id: string`

    Tagged ID of the federation rule.

  - `applies_to_all_workspaces: boolean`

    When true, this rule is enabled for every workspace in the org (including ones created after the rule). `workspace_ids` is ignored at exchange time.

  - `archived_at: string or null`

    If set, this rule is archived and rejects token exchange.

    format: date-time

  - `archived_by_actor_id: string or null`

    Tagged ID (`user_`/`svac_`) of the actor that archived this rule.

  - `attributes: map[string] or null`

    CEL expressions extracting named values from claims. Not yet supported; always null.

  - `created_at: string`

    When this rule was created.

    format: date-time

  - `created_by_actor_id: string or null`

    Tagged ID (`user_`/`svac_`) of the actor that created this rule.

  - `description: string or null`

    Optional free-text description.

  - `issuer_id: string`

    Tagged ID of the issuer whose tokens this rule accepts.

  - `issuer_name: string or null`

    Issuer's display name at read time.

  - `match: BetaFederationRuleMatch`

    Conditions the verified JWT must satisfy for this rule to apply. All populated matcher fields must pass.

    - `audience: optional string or null`

      Exact match against the `aud` claim (against any element, if the claim is an array). When omitted, the JWT's `aud` must still equal Anthropic's expected audience for the issuer; setting this field overrides that default.

      maxLength: 1024

    - `claims: optional map[string] or null`

      Exact-match `{claim: value}` pairs against top-level claims. Only string-valued claims can be matched; use `condition` for non-string claims.

    - `condition: optional string or null`

      CEL expression over claims for logic the structural fields can't express. Must evaluate to a boolean and may reference only the `claims` variable; a constant-true expression (such as `true`) is rejected with 400.

      maxLength: 4096

    - `subject_prefix: optional string or null`

      Matches the verified JWT's `sub` claim. Exact match unless the value ends with `*`, in which case it is a prefix match. Example: `repo:my-org/my-repo:ref:refs/heads/main`.

      maxLength: 1024

  - `name: string`

    Admin-chosen slug identifier.

  - `oauth_scope: string`

    Space-separated OAuth scopes granted on the minted token.

  - `target: BetaServiceAccountTarget`

    What this rule targets. Check `type` before reading the other fields. Tokens minted via a rule whose target `type` is `service_account` act as that service account.

    - `type: "service_account"`

    - `service_account_id: string`

      Tagged ID of the service account to mint tokens for.

    - `service_account_name: optional string or null`

      Service account's display name at read time. Ignored on writes.

  - `token_lifetime_seconds: number`

    Lifetime in seconds of access tokens minted via this rule. Minted tokens are capped at `max(60, min(this value, 2 × remaining assertion validity))` seconds.

  - `updated_at: string`

    When this rule was last updated.

    format: date-time

  - `updated_by_actor_id: string or null`

    Tagged ID (`user_`/`svac_`) of the actor that last updated this rule.

  - `workspace_id: string or null`

    Legacy single-workspace binding. Prefer `workspace_ids` and the `/federation_rules/{federation_rule_id}/workspaces` sub-resource for managing workspace enablement.

  - `workspace_ids: array of string`

    Tagged IDs of the workspaces this rule is enabled for. May be empty for older rules that only carry the legacy `workspace_id` binding. Ignored at exchange time when `applies_to_all_workspaces` is true (the list may still be non-empty).
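
The `match.subject_prefix` semantics can be modeled locally to preview which `sub` values a pattern would accept. This is a sketch of the documented behavior, not the server's implementation; `subject_matches` is a hypothetical helper and the subjects are illustrative.

```bash
# Hypothetical helper: succeeds if the sub claim ($2) satisfies the pattern ($1).
subject_matches() {
  case $1 in
    *\*)
      # A trailing * selects a prefix match on everything before it.
      prefix=${1%\*}
      case $2 in
        "$prefix"*) return 0 ;;
        *) return 1 ;;
      esac
      ;;
    *)
      # No trailing *: the values must be identical.
      [ "$2" = "$1" ]
      ;;
  esac
}

sub='repo:my-org/my-repo:ref:refs/heads/main'   # illustrative subject
if subject_matches 'repo:my-org/my-repo:*' "$sub"; then echo 'prefix match'; fi
if ! subject_matches 'repo:my-org/my-repo' "$sub"; then echo 'no exact match'; fi
```

Ending the prefix on a delimiter keeps it narrow: `repo:my-org/*` accepts only that owner, whereas `repo:my-org*` would also accept a subject beginning `repo:my-org-other/`.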

#### Errors

Any method can also return the general [HTTP errors](https://platform.claude.com/docs/en/api/errors?sdk=http).

Each code below is the value of `error.details.error_code` in the response body.

- `sandbox_egress_restricted` (HTTP status 403)

  The request came from a Claude sandbox with restricted network access, which is not allowed to make this request. Send it from outside the sandbox, or from a sandbox with unrestricted network access.
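
A client might branch on the error code as follows. This is a minimal sketch: `error_code` is a hypothetical helper, the sample body is trimmed to the documented `error.details.error_code` path, and the `sed` extraction assumes that key appears once (a JSON parser is more robust).

```bash
# Hypothetical helper: prints the error_code value found in a JSON body ($1).
# Assumes the "error_code" key appears once, with a string value.
error_code() {
  printf '%s\n' "$1" |
    sed -n 's/.*"error_code"[[:space:]]*:[[:space:]]*"\([^"]*\)".*/\1/p'
}

# Illustrative body, trimmed to the documented path; real bodies may carry more fields.
body='{"error": {"details": {"error_code": "sandbox_egress_restricted"}}}'

case $(error_code "$body") in
  sandbox_egress_restricted) echo 'Resend from outside the restricted sandbox.' ;;
  *) echo 'Handle as a general HTTP error.' ;;
esac
```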

#### Example

```bash
curl https://api.anthropic.com/v1/organizations/federation_rules \
    -H 'Content-Type: application/json' \
    -H 'anthropic-version: 2026-10-21' \
    -H "Authorization: Bearer $ANTHROPIC_API_KEY" \
    -d '{
          "issuer_id": "fdis_01SDCCSbTxrXDpWc1phhtcfK",
          "match": {
            "claims": {
              "event_name": "push",
              "ref": "refs/heads/main",
              "repository_id": "123456789",
              "repository_owner_id": "987654321"
            }
          },
          "name": "prod-deploy-pipeline",
          "oauth_scope": "workspace:developer",
          "target": {
            "service_account_id": "svac_01SDCCSbTxrXDpWc1phhtcfK",
            "type": "service_account"
          },
          "workspace_id": "wrkspc_01AbCdEfGhJkLmNpQrStUvWx"
        }'
```

##### Response (200)

```json
{
  "id": "fdrl_01SDCCSbTxrXDpWc1phhtcfK",
  "applies_to_all_workspaces": true,
  "archived_at": "2019-12-27T18:11:19.117Z",
  "archived_by_actor_id": "archived_by_actor_id",
  "attributes": {
    "foo": "string"
  },
  "created_at": "2024-10-30T23:58:27.427722Z",
  "created_by_actor_id": "created_by_actor_id",
  "description": "description",
  "issuer_id": "issuer_id",
  "issuer_name": "issuer_name",
  "match": {
    "audience": "audience",
    "claims": {
      "foo": "string"
    },
    "condition": "condition",
    "subject_prefix": "subject_prefix"
  },
  "name": "prod-deploy-pipeline",
  "oauth_scope": "oauth_scope",
  "target": {
    "service_account_id": "svac_01SDCCSbTxrXDpWc1phhtcfK",
    "type": "service_account",
    "service_account_name": "service_account_name"
  },
  "token_lifetime_seconds": 0,
  "type": "federation_rule",
  "updated_at": "2024-10-30T23:58:27.427722Z",
  "updated_by_actor_id": "updated_by_actor_id",
  "workspace_id": "workspace_id",
  "workspace_ids": [
    "string"
  ]
}
```
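
As a variation, a rule enabled for every workspace can omit `workspace_id` and combine a subject prefix with a CEL condition. This is a sketch under assumptions: `create_tag_rule`, the rule name, the repository, and `$ANTHROPIC_OAUTH_TOKEN` (an OAuth access token) are hypothetical, and the issuer is assumed to emit a string `ref` claim.

```bash
# Hypothetical wrapper; the rule name and repository are illustrative.
# Assumes the issuer emits a string "ref" claim.
# Both matcher fields are populated, so both must pass.
create_tag_rule() {
  curl https://api.anthropic.com/v1/organizations/federation_rules \
      -H 'Content-Type: application/json' \
      -H 'anthropic-version: 2026-10-21' \
      -H "Authorization: Bearer $ANTHROPIC_OAUTH_TOKEN" \
      -d '{
            "issuer_id": "fdis_01SDCCSbTxrXDpWc1phhtcfK",
            "applies_to_all_workspaces": true,
            "match": {
              "subject_prefix": "repo:my-org/my-repo:*",
              "condition": "claims.ref.startsWith(\"refs/tags/\")"
            },
            "name": "tag-release-pipeline",
            "oauth_scope": "workspace:inference",
            "target": {
              "service_account_id": "svac_01SDCCSbTxrXDpWc1phhtcfK",
              "type": "service_account"
            },
            "token_lifetime_seconds": 900
          }'
}
```

With `applies_to_all_workspaces` set, the target service account must still be a member of whichever workspace the caller selects at exchange time.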

### List Federation Rules

**GET** `/v1/organizations/federation_rules`

**Requires an OAuth access token with the `org:admin` scope**, from `ant auth login --scope org:admin` or a workload identity federation rule; Admin API keys are not accepted. See [Manage WIF with the Admin API](https://platform.claude.com/docs/en/manage-claude/wif-admin-api?sdk=http).

List federation rules in your organization.

Optionally filter by issuer with `issuer_id`. Archived rules are excluded
unless `include_archived=true`.

#### Query parameters

- `include_archived: optional boolean`

  Include archived rules in the results. Defaults to false.

  default: false

- `issuer_id: optional string`

  Filter to rules referencing this federation issuer.

- `limit: optional number`

  Number of results per page.

  default: 20, minimum: 1, maximum: 100

- `page: optional string`

  Opaque cursor from a previous response's `next_page`.
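
These parameters can be combined, for example to list every rule for one issuer, archived rules included. A minimal sketch, assuming a hypothetical `list_rules_for_issuer` wrapper and an `org:admin` OAuth access token in `$ANTHROPIC_OAUTH_TOKEN` (an illustrative name):

```bash
# Hypothetical wrapper. $1 = issuer ID (fdis_...).
# -G sends the --data-urlencode values as a URL-encoded query string on a GET.
list_rules_for_issuer() {
  curl -G https://api.anthropic.com/v1/organizations/federation_rules \
      --data-urlencode "issuer_id=$1" \
      --data-urlencode 'include_archived=true' \
      --data-urlencode 'limit=100' \
      -H 'anthropic-version: 2026-10-21' \
      -H "Authorization: Bearer $ANTHROPIC_OAUTH_TOKEN"
}

# Usage: list_rules_for_issuer fdis_01SDCCSbTxrXDpWc1phhtcfK
```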

#### Headers

- `"anthropic-version": optional string`

  The version of the Claude API you want to use.

  Read more about versioning and our version history [here](https://platform.claude.com/docs/en/api/versioning?sdk=http).

- `"anthropic-beta": optional array of AnthropicBeta`

  Optional header to specify the beta version(s) you want to use.

  - `string`

  - `"computer-use-2024-10-22"`

  - `"computer-use-2025-01-24"`

  - `"output-128k-2025-02-19"`

  - `"mcp-client-2025-04-04"`

  - `"mcp-client-2025-11-20"`

  - `"dev-full-thinking-2025-05-14"`

  - `"interleaved-thinking-2025-05-14"`

  - `"code-execution-2025-05-22"`

  - `"context-1m-2025-08-07"`

  - `"context-management-2025-06-27"`

  - `"model-context-window-exceeded-2025-08-26"`

  - `"fast-mode-2026-02-01"`

  - `"output-300k-2026-03-24"`

  - `"user-profiles-2026-03-24"`

  - `"user-profiles-2026-08-18"`

  - `"user-profiles-2026-09-04"`

  - `"advisor-tool-2026-03-01"`

  - `"managed-agents-2026-04-01"`

  - `"dreaming-2026-04-21"`

  - `"thinking-token-count-2026-05-13"`

  - `"server-side-fallback-2026-06-01"`

  - `"server-side-fallback-2026-07-01"`

  - `"fallback-credit-2026-06-01"`

  - `"fallback-credit-2026-07-01"`

  - `"agent-memory-2026-07-22"`

  - `"mid-conversation-tool-changes-2026-07-01"`

  - `"compact-2026-01-12"`

  - `"computer-use-2025-11-24"`

  - `"mcp-tunnels-2026-06-22"`

  - `"structured-outputs-2025-11-13"`

  - `"task-budgets-2026-03-13"`

  - `"thinking-display-updates-2026-08-18"`

  - `"mid-conversation-output-config-2026-07-01"`

  - `"thinking-binding-controls-2026-08-01"`

  - `"mid-conversation-system-clear-at-2026-08-21"`

  - `"compact-2026-09-04"`

  - `"inline-tools-2026-09-15"`

  - `"mcp-client-2026-09-15"`

  - `"ce-plugins-2026-09-01"`

  - `"spend-limit-reads-2026-09-26"`

  - `"telemetry-destinations-2026-08-11"`

  - `"webhooks-2026-10-07"`

  - `"admin-user-sign-out-2026-10-08"`

  - `"message-threads-2026-08-12"`

  - `"analytics-usage-cost-2026-08-24"`

  - `"experimental-claude-tag-2026-10-21"`

  - `"admin-ip-allowlist-2026-10-22"`

  - `"ce-claude-code-managed-settings-2026-10-06"`

  - `"ce-connectors-2026-09-16"`

  - `"ce-project-tags-2026-10-09"`

  - `"efs-2026-10-01"`

  - `"google-managed-data-controls-2026-09-01"`

  - `"mcp-client-2026-11-21"`

  - `"platform-efs-attestation-2026-11-05"`

  - `"resumption-2026-10-08"`

  - `"thinking-display-titles-2026-12-01"`

  - `"user-profiles-billing-2026-10-01"`

#### Returns

- `data: array of BetaFederationRule`

  - `type: "federation_rule"`

    default: federation_rule

  - `id: string`

    Tagged ID of the federation rule.

  - `applies_to_all_workspaces: boolean`

    When true, this rule is enabled for every workspace in the org (including ones created after the rule), and `workspace_ids` is ignored at exchange time.

  - `archived_at: string or null`

    If set, this rule is archived and rejects token exchange.

    format: date-time

  - `archived_by_actor_id: string or null`

    Tagged ID (`user_`/`svac_`) of the actor that archived this rule.

  - `attributes: map[string] or null`

    CEL expressions extracting named values from claims. Not yet supported; always null.

  - `created_at: string`

    When this rule was created.

    format: date-time

  - `created_by_actor_id: string or null`

    Tagged ID (`user_`/`svac_`) of the actor that created this rule.

  - `description: string or null`

    Optional free-text description.

  - `issuer_id: string`

    Tagged ID of the issuer whose tokens this rule accepts.

  - `issuer_name: string or null`

    Issuer's display name at read time.

  - `match: BetaFederationRuleMatch`

    Conditions the verified JWT must satisfy for this rule to apply. All populated matcher fields must pass.

    - `audience: optional string or null`

      Exact match against the `aud` claim (against any element, if the claim is an array). When omitted, the JWT's `aud` must still equal Anthropic's expected audience for the issuer; setting this field overrides that default.

      maxLength: 1024

    - `claims: optional map[string] or null`

      Exact-match `{claim: value}` pairs against top-level claims. Only string-valued claims can be matched; use `condition` for non-string claims.

    - `condition: optional string or null`

      CEL expression over claims for logic the structural fields can't express. Must evaluate to a boolean and may reference only the `claims` variable; a constant-true expression (such as `true`) is rejected with 400.

      maxLength: 4096

    - `subject_prefix: optional string or null`

      Matches the verified JWT's `sub` claim. Exact match unless the value ends with `*`, in which case it is a prefix match. Example: `repo:my-org/my-repo:ref:refs/heads/main`.

      maxLength: 1024

  - `name: string`

    Admin-chosen slug identifier.

  - `oauth_scope: string`

    Space-separated OAuth scopes granted on the minted token.

  - `target: BetaServiceAccountTarget`

    What this rule targets. Check `type` before reading the other fields. Tokens minted via a rule whose target `type` is `service_account` act as that service account.

    - `type: "service_account"`

    - `service_account_id: string`

      Tagged ID of the service account to mint tokens for.

    - `service_account_name: optional string or null`

      Service account's display name at read time. Ignored on writes.

  - `token_lifetime_seconds: number`

    Lifetime in seconds of access tokens minted via this rule. Minted tokens are capped at `max(60, min(this value, 2 × remaining assertion validity))` seconds.

  - `updated_at: string`

    When this rule was last updated.

    format: date-time

  - `updated_by_actor_id: string or null`

    Tagged ID (`user_`/`svac_`) of the actor that last updated this rule.

  - `workspace_id: string or null`

    Legacy single-workspace binding. Prefer `workspace_ids` and the `/federation_rules/{federation_rule_id}/workspaces` sub-resource for managing workspace enablement.

  - `workspace_ids: array of string`

    Tagged IDs of the workspaces this rule is enabled for. May be empty for older rules that only carry the legacy `workspace_id` binding. Ignored at exchange time when `applies_to_all_workspaces` is true (the list may still be non-empty).

- `next_page: string or null`

  Opaque cursor for the next page, or null if there are no more results.

#### Example

```bash
curl https://api.anthropic.com/v1/organizations/federation_rules \
    -H 'anthropic-version: 2026-10-21' \
    -H "Authorization: Bearer $ANTHROPIC_API_KEY"
```

##### Response (200)

```json
{
  "data": [
    {
      "id": "fdrl_01SDCCSbTxrXDpWc1phhtcfK",
      "applies_to_all_workspaces": true,
      "archived_at": "2019-12-27T18:11:19.117Z",
      "archived_by_actor_id": "archived_by_actor_id",
      "attributes": {
        "foo": "string"
      },
      "created_at": "2024-10-30T23:58:27.427722Z",
      "created_by_actor_id": "created_by_actor_id",
      "description": "description",
      "issuer_id": "issuer_id",
      "issuer_name": "issuer_name",
      "match": {
        "audience": "audience",
        "claims": {
          "foo": "string"
        },
        "condition": "condition",
        "subject_prefix": "subject_prefix"
      },
      "name": "prod-deploy-pipeline",
      "oauth_scope": "oauth_scope",
      "target": {
        "service_account_id": "svac_01SDCCSbTxrXDpWc1phhtcfK",
        "type": "service_account",
        "service_account_name": "service_account_name"
      },
      "token_lifetime_seconds": 0,
      "type": "federation_rule",
      "updated_at": "2024-10-30T23:58:27.427722Z",
      "updated_by_actor_id": "updated_by_actor_id",
      "workspace_id": "workspace_id",
      "workspace_ids": [
        "string"
      ]
    }
  ],
  "next_page": "next_page"
}
```
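
To read every page, pass each response's `next_page` back as `page` until it is null. A minimal sketch: `list_all_rules` and `$ANTHROPIC_OAUTH_TOKEN` (an `org:admin` OAuth access token) are hypothetical names, and the `sed` extraction assumes `next_page` appears once per response (a JSON parser is more robust).

```bash
# Hypothetical helper: prints the raw JSON body of each page in order.
list_all_rules() {
  page=''
  while :; do
    # The page parameter is added only when a cursor is set (not on the first request).
    body=$(curl -sf -G https://api.anthropic.com/v1/organizations/federation_rules \
        -H 'anthropic-version: 2026-10-21' \
        -H "Authorization: Bearer $ANTHROPIC_OAUTH_TOKEN" \
        --data-urlencode 'limit=100' \
        ${page:+--data-urlencode "page=$page"}) || return 1
    printf '%s\n' "$body"

    # Assumes one "next_page" key; a null value yields an empty string.
    page=$(printf '%s\n' "$body" |
      sed -n 's/.*"next_page"[[:space:]]*:[[:space:]]*"\([^"]*\)".*/\1/p')
    [ -n "$page" ] || break
  done
}
```

Because the cursor is opaque, the sketch URL-encodes it and passes it back unchanged rather than interpreting it.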

### Get Federation Rule

**GET** `/v1/organizations/federation_rules/{federation_rule_id}`

**Requires an OAuth access token with the `org:admin` scope**, from `ant auth login --scope org:admin` or a workload identity federation rule; Admin API keys are not accepted. See [Manage WIF with the Admin API](https://platform.claude.com/docs/en/manage-claude/wif-admin-api?sdk=http).

Retrieve a federation rule by its ID (`fdrl_...`).

#### Path parameters

- `federation_rule_id: string`

  ID of the federation rule.

#### Headers

- `"anthropic-version": optional string`

  The version of the Claude API you want to use.

  Read more about versioning and our version history [here](https://platform.claude.com/docs/en/api/versioning?sdk=http).

- `"anthropic-beta": optional array of AnthropicBeta`

  Optional header to specify the beta version(s) you want to use.

  - `string`

  - `"computer-use-2024-10-22"`

  - `"computer-use-2025-01-24"`

  - `"output-128k-2025-02-19"`

  - `"mcp-client-2025-04-04"`

  - `"mcp-client-2025-11-20"`

  - `"dev-full-thinking-2025-05-14"`

  - `"interleaved-thinking-2025-05-14"`

  - `"code-execution-2025-05-22"`

  - `"context-1m-2025-08-07"`

  - `"context-management-2025-06-27"`

  - `"model-context-window-exceeded-2025-08-26"`

  - `"fast-mode-2026-02-01"`

  - `"output-300k-2026-03-24"`

  - `"user-profiles-2026-03-24"`

  - `"user-profiles-2026-08-18"`

  - `"user-profiles-2026-09-04"`

  - `"advisor-tool-2026-03-01"`

  - `"managed-agents-2026-04-01"`

  - `"dreaming-2026-04-21"`

  - `"thinking-token-count-2026-05-13"`

  - `"server-side-fallback-2026-06-01"`

  - `"server-side-fallback-2026-07-01"`

  - `"fallback-credit-2026-06-01"`

  - `"fallback-credit-2026-07-01"`

  - `"agent-memory-2026-07-22"`

  - `"mid-conversation-tool-changes-2026-07-01"`

  - `"compact-2026-01-12"`

  - `"computer-use-2025-11-24"`

  - `"mcp-tunnels-2026-06-22"`

  - `"structured-outputs-2025-11-13"`

  - `"task-budgets-2026-03-13"`

  - `"thinking-display-updates-2026-08-18"`

  - `"mid-conversation-output-config-2026-07-01"`

  - `"thinking-binding-controls-2026-08-01"`

  - `"mid-conversation-system-clear-at-2026-08-21"`

  - `"compact-2026-09-04"`

  - `"inline-tools-2026-09-15"`

  - `"mcp-client-2026-09-15"`

  - `"ce-plugins-2026-09-01"`

  - `"spend-limit-reads-2026-09-26"`

  - `"telemetry-destinations-2026-08-11"`

  - `"webhooks-2026-10-07"`

  - `"admin-user-sign-out-2026-10-08"`

  - `"message-threads-2026-08-12"`

  - `"analytics-usage-cost-2026-08-24"`

  - `"experimental-claude-tag-2026-10-21"`

  - `"admin-ip-allowlist-2026-10-22"`

  - `"ce-claude-code-managed-settings-2026-10-06"`

  - `"ce-connectors-2026-09-16"`

  - `"ce-project-tags-2026-10-09"`

  - `"efs-2026-10-01"`

  - `"google-managed-data-controls-2026-09-01"`

  - `"mcp-client-2026-11-21"`

  - `"platform-efs-attestation-2026-11-05"`

  - `"resumption-2026-10-08"`

  - `"thinking-display-titles-2026-12-01"`

  - `"user-profiles-billing-2026-10-01"`

#### Returns

- `BetaFederationRule object`

  Authorization rule binding an external OIDC identity to Anthropic.

  The rule evaluates the match conditions and mints an OAuth access token
  for the resolved target. The token is scoped to a single workspace where
  the rule is enabled; when the rule is enabled for more than one, the
  caller chooses the workspace at exchange time.

  For rules enabled via `workspace_ids` or `applies_to_all_workspaces`, the
  target service account must be a member of that workspace (it is
  implicitly a member of the default workspace). Rules carrying only the
  legacy `workspace_id` binding do not enforce this membership check.

  - `type: "federation_rule"`

    default: federation_rule

  - `id: string`

    Tagged ID of the federation rule.

  - `applies_to_all_workspaces: boolean`

    When true, this rule is enabled for every workspace in the org (including ones created after the rule), and `workspace_ids` is ignored at exchange time.

  - `archived_at: string or null`

    If set, this rule is archived and rejects token exchange.

    format: date-time

  - `archived_by_actor_id: string or null`

    Tagged ID (`user_`/`svac_`) of the actor that archived this rule.

  - `attributes: map[string] or null`

    CEL expressions extracting named values from claims. Not yet supported; always null.

  - `created_at: string`

    When this rule was created.

    format: date-time

  - `created_by_actor_id: string or null`

    Tagged ID (`user_`/`svac_`) of the actor that created this rule.

  - `description: string or null`

    Optional free-text description.

  - `issuer_id: string`

    Tagged ID of the issuer whose tokens this rule accepts.

  - `issuer_name: string or null`

    Issuer's display name at read time.

  - `match: BetaFederationRuleMatch`

    Conditions the verified JWT must satisfy for this rule to apply. All populated matcher fields must pass.

    - `audience: optional string or null`

      Exact match against the `aud` claim (against any element, if the claim is an array). When omitted, the JWT's `aud` must still equal Anthropic's expected audience for the issuer; setting this field overrides that default.

      maxLength: 1024

    - `claims: optional map[string] or null`

      Exact-match `{claim: value}` pairs against top-level claims. Only string-valued claims can be matched; use `condition` for non-string claims.

    - `condition: optional string or null`

      CEL expression over claims for logic the structural fields can't express. Must evaluate to a boolean and may reference only the `claims` variable; a constant-true expression (such as `true`) is rejected with 400.

      maxLength: 4096

    - `subject_prefix: optional string or null`

      Matches the verified JWT's `sub` claim. Exact match unless the value ends with `*`, in which case it is a prefix match. Example: `repo:my-org/my-repo:ref:refs/heads/main`.

      maxLength: 1024

  - `name: string`

    Admin-chosen slug identifier.

  - `oauth_scope: string`

    Space-separated OAuth scopes granted on the minted token.

  - `target: BetaServiceAccountTarget`

    What this rule targets. Check `type` before reading the other fields. Tokens minted via a rule whose target `type` is `service_account` act as that service account.

    - `type: "service_account"`

    - `service_account_id: string`

      Tagged ID of the service account to mint tokens for.

    - `service_account_name: optional string or null`

      Service account's display name at read time. Ignored on writes.

  - `token_lifetime_seconds: number`

    Lifetime in seconds of access tokens minted via this rule. Minted tokens are capped at `max(60, min(this value, 2 × remaining assertion validity))` seconds.

  - `updated_at: string`

    When this rule was last updated.

    format: date-time

  - `updated_by_actor_id: string or null`

    Tagged ID (`user_`/`svac_`) of the actor that last updated this rule.

  - `workspace_id: string or null`

    Legacy single-workspace binding. Prefer `workspace_ids` and the `/federation_rules/{federation_rule_id}/workspaces` sub-resource for managing workspace enablement.

  - `workspace_ids: array of string`

    Tagged IDs of the workspaces this rule is enabled for. May be empty for older rules that only carry the legacy `workspace_id` binding. Ignored at exchange time when `applies_to_all_workspaces` is true (the list may still be non-empty).
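
One way to read the archive and workspace fields together is sketched here. `rule_enabled_for` and the workspace IDs are hypothetical, the sketch checks the legacy `workspace_id` for older rules that carry only that binding, and it does not model match conditions or service account membership.

```bash
# Hypothetical helper: succeeds if the rule looks usable for workspace $5.
# $1 = archived_at ("null" if unset)   $2 = applies_to_all_workspaces
# $3 = workspace_ids, space-separated  $4 = legacy workspace_id
rule_enabled_for() {
  if [ "$1" != null ]; then return 1; fi   # archived rules reject exchange
  if [ "$2" = true ]; then return 0; fi    # workspace_ids is ignored
  for id in $3; do                         # unquoted: split on spaces
    if [ "$id" = "$5" ]; then return 0; fi
  done
  # Older rules may carry only the legacy binding, with workspace_ids empty.
  [ -z "$3" ] && [ "$4" = "$5" ]
}

if rule_enabled_for null false 'wrkspc_a wrkspc_b' null wrkspc_b; then
  echo 'enabled'
fi
```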

#### Example

```bash
curl https://api.anthropic.com/v1/organizations/federation_rules/$FEDERATION_RULE_ID \
    -H 'anthropic-version: 2026-10-21' \
    -H "Authorization: Bearer $ANTHROPIC_API_KEY"
```

##### Response (200)

```json
{
  "id": "fdrl_01SDCCSbTxrXDpWc1phhtcfK",
  "applies_to_all_workspaces": true,
  "archived_at": "2019-12-27T18:11:19.117Z",
  "archived_by_actor_id": "archived_by_actor_id",
  "attributes": {
    "foo": "string"
  },
  "created_at": "2024-10-30T23:58:27.427722Z",
  "created_by_actor_id": "created_by_actor_id",
  "description": "description",
  "issuer_id": "issuer_id",
  "issuer_name": "issuer_name",
  "match": {
    "audience": "audience",
    "claims": {
      "foo": "string"
    },
    "condition": "condition",
    "subject_prefix": "subject_prefix"
  },
  "name": "prod-deploy-pipeline",
  "oauth_scope": "oauth_scope",
  "target": {
    "service_account_id": "svac_01SDCCSbTxrXDpWc1phhtcfK",
    "type": "service_account",
    "service_account_name": "service_account_name"
  },
  "token_lifetime_seconds": 0,
  "type": "federation_rule",
  "updated_at": "2024-10-30T23:58:27.427722Z",
  "updated_by_actor_id": "updated_by_actor_id",
  "workspace_id": "workspace_id",
  "workspace_ids": [
    "string"
  ]
}
```

### Update Federation Rule

**POST** `/v1/organizations/federation_rules/{federation_rule_id}`

**Requires an OAuth access token with the `org:admin` scope**, from `ant auth login --scope org:admin` or a workload identity federation rule; Admin API keys are not accepted. See [Manage WIF with the Admin API](https://platform.claude.com/docs/en/manage-claude/wif-admin-api?sdk=http).

Partially update a federation rule.

`issuer_id` is immutable. `match` and `target` are replaced as whole
objects when set. Referenced service accounts and workspaces must exist
in your organization; invalid references are rejected with a 400 error.
Updating an archived rule also returns 400; create a new rule instead.

Rules on well-known shared issuers (GitHub Actions, GitLab, Buildkite,
Terraform Cloud, Google) must constrain tenant identity via an
identity-bearing claim, a tenant-pinning subject prefix (such as
`repo:YOUR_ORG/...`), or a CEL condition referencing one of those
identity claims (e.g. `claims.repository_owner`). On these issuers the
requirement is re-checked on every update: if an existing rule's stored
match does not yet constrain tenant identity, any update (even a rename
or description change) must also supply a conforming `match` in the same
request.

With an OAuth token, you can manage rules whose `oauth_scope` is
`workspace:developer` or `workspace:inference`. For other scopes, you may
need a Console session. See
[Permissions and constraints](https://platform.claude.com/docs/en/manage-claude/wif-admin-api?sdk=http#permissions-and-constraints).
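
For example, renaming a GitHub Actions rule whose stored match does not yet pin a tenant might look like this. It is a sketch under assumptions: `rename_rule`, the new name, the repository, and `$ANTHROPIC_OAUTH_TOKEN` (an `org:admin` OAuth access token) are hypothetical.

```bash
# Hypothetical wrapper. $1 = federation rule ID (fdrl_...).
# The name and repository are illustrative; -d makes this a POST.
rename_rule() {
  curl "https://api.anthropic.com/v1/organizations/federation_rules/$1" \
      -H 'Content-Type: application/json' \
      -H 'anthropic-version: 2026-10-21' \
      -H "Authorization: Bearer $ANTHROPIC_OAUTH_TOKEN" \
      -d '{
            "name": "prod-deploy-pipeline-v2",
            "match": {
              "subject_prefix": "repo:my-org/my-repo:ref:refs/heads/main"
            }
          }'
}

# Usage: rename_rule fdrl_01SDCCSbTxrXDpWc1phhtcfK
```

Because `match` is replaced as a whole object, include any existing `audience`, `claims`, or `condition` values you want to keep.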

#### Path parameters

- `federation_rule_id: string`

  ID of the federation rule to update.

#### Headers

- `"anthropic-version": optional string`

  The version of the Claude API you want to use.

  Read more about versioning and our version history [here](https://platform.claude.com/docs/en/api/versioning?sdk=http).

- `"anthropic-beta": optional array of AnthropicBeta`

  Optional header to specify the beta version(s) you want to use.

  - `string`

  - `"computer-use-2024-10-22"`

  - `"computer-use-2025-01-24"`

  - `"output-128k-2025-02-19"`

  - `"mcp-client-2025-04-04"`

  - `"mcp-client-2025-11-20"`

  - `"dev-full-thinking-2025-05-14"`

  - `"interleaved-thinking-2025-05-14"`

  - `"code-execution-2025-05-22"`

  - `"context-1m-2025-08-07"`

  - `"context-management-2025-06-27"`

  - `"model-context-window-exceeded-2025-08-26"`

  - `"fast-mode-2026-02-01"`

  - `"output-300k-2026-03-24"`

  - `"user-profiles-2026-03-24"`

  - `"user-profiles-2026-08-18"`

  - `"user-profiles-2026-09-04"`

  - `"advisor-tool-2026-03-01"`

  - `"managed-agents-2026-04-01"`

  - `"dreaming-2026-04-21"`

  - `"thinking-token-count-2026-05-13"`

  - `"server-side-fallback-2026-06-01"`

  - `"server-side-fallback-2026-07-01"`

  - `"fallback-credit-2026-06-01"`

  - `"fallback-credit-2026-07-01"`

  - `"agent-memory-2026-07-22"`

  - `"mid-conversation-tool-changes-2026-07-01"`

  - `"compact-2026-01-12"`

  - `"computer-use-2025-11-24"`

  - `"mcp-tunnels-2026-06-22"`

  - `"structured-outputs-2025-11-13"`

  - `"task-budgets-2026-03-13"`

  - `"thinking-display-updates-2026-08-18"`

  - `"mid-conversation-output-config-2026-07-01"`

  - `"thinking-binding-controls-2026-08-01"`

  - `"mid-conversation-system-clear-at-2026-08-21"`

  - `"compact-2026-09-04"`

  - `"inline-tools-2026-09-15"`

  - `"mcp-client-2026-09-15"`

  - `"ce-plugins-2026-09-01"`

  - `"spend-limit-reads-2026-09-26"`

  - `"telemetry-destinations-2026-08-11"`

  - `"webhooks-2026-10-07"`

  - `"admin-user-sign-out-2026-10-08"`

  - `"message-threads-2026-08-12"`

  - `"analytics-usage-cost-2026-08-24"`

  - `"experimental-claude-tag-2026-10-21"`

  - `"admin-ip-allowlist-2026-10-22"`

  - `"ce-claude-code-managed-settings-2026-10-06"`

  - `"ce-connectors-2026-09-16"`

  - `"ce-project-tags-2026-10-09"`

  - `"efs-2026-10-01"`

  - `"google-managed-data-controls-2026-09-01"`

  - `"mcp-client-2026-11-21"`

  - `"platform-efs-attestation-2026-11-05"`

  - `"resumption-2026-10-08"`

  - `"thinking-display-titles-2026-12-01"`

  - `"user-profiles-billing-2026-10-01"`

#### Body parameters

- `applies_to_all_workspaces: optional boolean or null`

  When true, enables this rule for every workspace in the org (including workspaces created later). Setting `false` is rejected with 400 if no workspace would remain enabled; a rule with only a legacy `workspace_id` binding continues to mint.

- `attributes: optional map[string] or null`

  Replaces the `{name: expr}` CEL expressions that extract named values from claims. Send `null` to clear them. Not yet supported; any non-empty value is rejected with 400.

- `description: optional string or null`

  Replaces the description. Omit to leave unchanged; send `null` to clear (the field is stored as an empty string).

  maxLength: 2000

- `match: optional BetaFederationRuleMatch or null`

  Replaces the entire match object. All populated matcher fields must pass.

  - `audience: optional string or null`

    Exact match against the `aud` claim (against any element, if the claim is an array). When omitted, the JWT's `aud` must still equal Anthropic's expected audience for the issuer; setting this field overrides that default.

    maxLength: 1024

  - `claims: optional map[string] or null`

    Exact-match `{claim: value}` pairs against top-level claims. Only string-valued claims can be matched; use `condition` for non-string claims.

  - `condition: optional string or null`

    CEL expression over claims for logic the structural fields can't express. Must evaluate to a boolean and may reference only the `claims` variable; a constant-true expression (such as `true`) is rejected with 400.

    maxLength: 4096

  - `subject_prefix: optional string or null`

    Matches the verified JWT's `sub` claim. Exact match unless the value ends with `*`, in which case it is a prefix match. Example: `repo:my-org/my-repo:ref:refs/heads/main`.

    maxLength: 1024

- `name: optional string or null`

  Replaces the slug identifier (lowercase, digits, hyphens). Unique within the organization; a duplicate name returns 409.

  minLength: 1, maxLength: 255

- `oauth_scope: optional string or null`

  Replaces the space-separated OAuth scopes granted on minted tokens. With an OAuth token, you can set `workspace:developer` or `workspace:inference`. To set other scopes, such as `org:admin`, you may need a Console session. See [Permissions and constraints](https://platform.claude.com/docs/en/manage-claude/wif-admin-api?sdk=http#permissions-and-constraints).

  minLength: 1

- `target: optional BetaServiceAccountTarget or null`

  Replaces the entire target object. Currently always a `service_account` target.

  - `type: "service_account"`

  - `service_account_id: string`

    Tagged ID of the service account to mint tokens for.

  - `service_account_name: optional string or null`

    Service account's display name at read time. Ignored on writes.

- `token_lifetime_seconds: optional number or null`

  Replaces the lifetime in seconds for access tokens minted via this rule (60-86400). Minted tokens are capped at `max(60, min(this value, 2 × remaining assertion validity))` seconds.

  minimum: 60, maximum: 86400

- `workspace_id: optional string or null`

  Replaces the existing single workspace enablement (the previous one is removed). Rejected with 400 if the rule is enabled for more than one workspace; use the `/federation_rules/{federation_rule_id}/workspaces` sub-resource instead.
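
A partial update sends only the fields to change. This minimal sketch clears the description and shortens the token lifetime; `tighten_rule` and `$ANTHROPIC_OAUTH_TOKEN` (an `org:admin` OAuth access token) are hypothetical names, and the rule's stored `match` is assumed to already satisfy any tenant identity requirement.

```bash
# Hypothetical wrapper. $1 = federation rule ID (fdrl_...).
# "description": null clears the description; 900 is an illustrative lifetime.
# Assumes the stored match already constrains tenant identity where required.
tighten_rule() {
  curl "https://api.anthropic.com/v1/organizations/federation_rules/$1" \
      -H 'Content-Type: application/json' \
      -H 'anthropic-version: 2026-10-21' \
      -H "Authorization: Bearer $ANTHROPIC_OAUTH_TOKEN" \
      -d '{"description": null, "token_lifetime_seconds": 900}'
}

# Usage: tighten_rule fdrl_01SDCCSbTxrXDpWc1phhtcfK
```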

#### Returns

- `BetaFederationRule object`

  Authorization rule binding an external OIDC identity to Anthropic.

  The rule evaluates the match conditions and mints an OAuth access token
  for the resolved target. The token is scoped to a single workspace where
  the rule is enabled; when the rule is enabled for more than one, the
  caller chooses the workspace at exchange time.

  For rules enabled via `workspace_ids` or `applies_to_all_workspaces`, the
  target service account must be a member of that workspace (it is
  implicitly a member of the default workspace). Rules carrying only the
  legacy `workspace_id` binding do not enforce this membership check.

  - `type: "federation_rule"`

    default: federation_rule

  - `id: string`

    Tagged ID of the federation rule.

  - `applies_to_all_workspaces: boolean`

    When true, this rule is enabled for every workspace in the org (including ones created after the rule), and `workspace_ids` is ignored at exchange time.

  - `archived_at: string or null`

    If set, this rule is archived and rejects token exchange.

    format: date-time

  - `archived_by_actor_id: string or null`

    Tagged ID (`user_`/`svac_`) of the actor that archived this rule.

  - `attributes: map[string] or null`

    CEL expressions extracting named values from claims. Not yet supported; always null.

  - `created_at: string`

    When this rule was created.

    format: date-time

  - `created_by_actor_id: string or null`

    Tagged ID (`user_`/`svac_`) of the actor that created this rule.

  - `description: string or null`

    Optional free-text description.

  - `issuer_id: string`

    Tagged ID of the issuer whose tokens this rule accepts.

  - `issuer_name: string or null`

    Issuer's display name at read time.

  - `match: BetaFederationRuleMatch`

    Conditions the verified JWT must satisfy for this rule to apply. All populated matcher fields must pass.

    - `audience: optional string or null`

      Exact match against the `aud` claim (against any element, if the claim is an array). When omitted, the JWT's `aud` must still equal Anthropic's expected audience for the issuer; setting this field overrides that default.

      maxLength: 1024

    - `claims: optional map[string] or null`

      Exact-match `{claim: value}` pairs against top-level claims. Only string-valued claims can be matched; use `condition` for non-string claims.

    - `condition: optional string or null`

      CEL expression over claims for logic the structural fields can't express. Must evaluate to a boolean and may reference only the `claims` variable; a constant-true expression (such as `true`) is rejected with 400.

      maxLength: 4096

    - `subject_prefix: optional string or null`

      Matched against the verified JWT `sub` claim. Exact match unless the value ends with `*`, in which case it is a prefix match. Example: `repo:my-org/my-repo:ref:refs/heads/main`.

      maxLength: 1024

  - `name: string`

    Admin-chosen slug identifier.

  - `oauth_scope: string`

    Space-separated OAuth scopes granted on the minted token.

  - `target: BetaServiceAccountTarget`

    What this rule targets. Check `type` before reading the other fields. Tokens minted via a rule whose target `type` is `service_account` act as that service account.

    - `type: "service_account"`

    - `service_account_id: string`

      Tagged ID of the service account to mint tokens for.

    - `service_account_name: optional string or null`

      Service account's display name at read time. Ignored on writes.

  - `token_lifetime_seconds: number`

    Lifetime in seconds of access tokens minted via this rule. Minted tokens are capped at `max(60, min(this value, 2 × remaining assertion validity))` seconds.

  - `updated_at: string`

    When this rule was last updated.

    format: date-time

  - `updated_by_actor_id: string or null`

    Tagged ID (`user_`/`svac_`) of the actor that last updated this rule.

  - `workspace_id: string or null`

    Legacy single-workspace binding. Prefer `workspace_ids` and the `/federation_rules/{federation_rule_id}/workspaces` sub-resource for managing workspace enablement.

  - `workspace_ids: array of string`

    Tagged IDs of the workspaces this rule is enabled for. May be empty for older rules that only carry the legacy `workspace_id` binding. Ignored at exchange time when `applies_to_all_workspaces` is true (the list may still be non-empty).
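
The `token_lifetime_seconds` cap above is easier to follow with numbers. This is a minimal sketch of the formula, not the server's implementation. The `lifetime_cap` helper and the sample values are hypothetical, and it assumes "remaining assertion validity" means the whole seconds left before the presented JWT expires.

```bash
# Hypothetical helper: max(60, min(configured, 2 * remaining)).
lifetime_cap() {
  configured=$1  # the rule's token_lifetime_seconds
  remaining=$2   # assumption: whole seconds until the presented JWT expires
  cap=$((2 * remaining))
  if [ "$configured" -lt "$cap" ]; then cap=$configured; fi  # min(...)
  if [ "$cap" -lt 60 ]; then cap=60; fi                      # max(60, ...)
  echo "$cap"
}

lifetime_cap 3600 7200  # 3600 (the configured value is the limit)
lifetime_cap 3600 300   # 600 (twice the remaining validity is the limit)
lifetime_cap 3600 10    # 60 (the 60-second floor applies)
```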

#### Errors

Any method can also return the general [HTTP errors](https://platform.claude.com/docs/en/api/errors?sdk=http).

Each code below is the value of `error.details.error_code` in the response body.

- `sandbox_egress_restricted` (HTTP status 403)

  The request came from a Claude sandbox with restricted network access, and such sandboxes are not allowed to make it. Send it from outside the sandbox, or from a sandbox with unrestricted network access.
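
A client can branch on `error.details.error_code` to decide what to do next. In this minimal sketch, `error_code` and `explain_error` are hypothetical helpers, the sample body is trimmed to the documented path, and `sed` stands in for a real JSON parser on the assumption that the key and its value share a line.

```bash
# Hypothetical helper: print the "error_code" string value read from stdin.
# Assumption: the key appears once, with its value on the same line.
error_code() {
  sed -n 's/.*"error_code"[[:space:]]*:[[:space:]]*"\([^"]*\)".*/\1/p'
}

# Hypothetical helper: map a response body to a next step.
explain_error() {
  code=$(printf '%s\n' "$1" | error_code)
  case "$code" in
    sandbox_egress_restricted) echo "resend from an unrestricted network" ;;
    "")                        echo "no error_code: see the general HTTP errors" ;;
    *)                         echo "unhandled error_code: $code" ;;
  esac
}

# Sample body, trimmed to the documented path.
explain_error '{"error": {"details": {"error_code": "sandbox_egress_restricted"}}}'
```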

#### Example

```bash
curl https://api.anthropic.com/v1/organizations/federation_rules/$FEDERATION_RULE_ID \
    -H 'Content-Type: application/json' \
    -H 'anthropic-version: 2026-10-21' \
    -H "Authorization: Bearer $ANTHROPIC_API_KEY" \
    -d '{}'
```

##### Response (200)

```json
{
  "id": "fdrl_01SDCCSbTxrXDpWc1phhtcfK",
  "applies_to_all_workspaces": true,
  "archived_at": "2019-12-27T18:11:19.117Z",
  "archived_by_actor_id": "archived_by_actor_id",
  "attributes": {
    "foo": "string"
  },
  "created_at": "2024-10-30T23:58:27.427722Z",
  "created_by_actor_id": "created_by_actor_id",
  "description": "description",
  "issuer_id": "issuer_id",
  "issuer_name": "issuer_name",
  "match": {
    "audience": "audience",
    "claims": {
      "foo": "string"
    },
    "condition": "condition",
    "subject_prefix": "subject_prefix"
  },
  "name": "prod-deploy-pipeline",
  "oauth_scope": "oauth_scope",
  "target": {
    "service_account_id": "svac_01SDCCSbTxrXDpWc1phhtcfK",
    "type": "service_account",
    "service_account_name": "service_account_name"
  },
  "token_lifetime_seconds": 0,
  "type": "federation_rule",
  "updated_at": "2024-10-30T23:58:27.427722Z",
  "updated_by_actor_id": "updated_by_actor_id",
  "workspace_id": "workspace_id",
  "workspace_ids": [
    "string"
  ]
}
```

### Archive Federation Rule

**POST** `/v1/organizations/federation_rules/{federation_rule_id}/archive`

**Requires an OAuth access token with the `org:admin` scope**, from `ant auth login --scope org:admin` or a workload identity federation rule; Admin API keys are not accepted. See [Manage WIF with the Admin API](https://platform.claude.com/docs/en/manage-claude/wif-admin-api?sdk=http).

Archive a federation rule.

Token exchange through this rule stops immediately. The operation is
idempotent; re-archiving returns the rule with its original `archived_at`.
Archiving clears the rule's workspace targeting (`workspace_id` and
`workspace_ids` are emptied). Tokens minted before the rule was archived
remain valid until they expire. With an OAuth token, you can
manage rules whose `oauth_scope` is `workspace:developer` or
`workspace:inference`. For other scopes, you may need a Console session. See
[Permissions and
constraints](https://platform.claude.com/docs/en/manage-claude/wif-admin-api?sdk=http#permissions-and-constraints).

#### Path parameters

- `federation_rule_id: string`

  ID of the federation rule to archive.

#### Headers

- `"anthropic-version": optional string`

  The version of the Claude API you want to use.

  Read more about versioning and our version history [here](https://platform.claude.com/docs/en/api/versioning?sdk=http).

- `"anthropic-beta": optional array of AnthropicBeta`

  Optional header to specify the beta version(s) you want to use.

  - `string`

  - `"computer-use-2024-10-22"`

  - `"computer-use-2025-01-24"`

  - `"output-128k-2025-02-19"`

  - `"mcp-client-2025-04-04"`

  - `"mcp-client-2025-11-20"`

  - `"dev-full-thinking-2025-05-14"`

  - `"interleaved-thinking-2025-05-14"`

  - `"code-execution-2025-05-22"`

  - `"context-1m-2025-08-07"`

  - `"context-management-2025-06-27"`

  - `"model-context-window-exceeded-2025-08-26"`

  - `"fast-mode-2026-02-01"`

  - `"output-300k-2026-03-24"`

  - `"user-profiles-2026-03-24"`

  - `"user-profiles-2026-08-18"`

  - `"user-profiles-2026-09-04"`

  - `"advisor-tool-2026-03-01"`

  - `"managed-agents-2026-04-01"`

  - `"dreaming-2026-04-21"`

  - `"thinking-token-count-2026-05-13"`

  - `"server-side-fallback-2026-06-01"`

  - `"server-side-fallback-2026-07-01"`

  - `"fallback-credit-2026-06-01"`

  - `"fallback-credit-2026-07-01"`

  - `"agent-memory-2026-07-22"`

  - `"mid-conversation-tool-changes-2026-07-01"`

  - `"compact-2026-01-12"`

  - `"computer-use-2025-11-24"`

  - `"mcp-tunnels-2026-06-22"`

  - `"structured-outputs-2025-11-13"`

  - `"task-budgets-2026-03-13"`

  - `"thinking-display-updates-2026-08-18"`

  - `"mid-conversation-output-config-2026-07-01"`

  - `"thinking-binding-controls-2026-08-01"`

  - `"mid-conversation-system-clear-at-2026-08-21"`

  - `"compact-2026-09-04"`

  - `"inline-tools-2026-09-15"`

  - `"mcp-client-2026-09-15"`

  - `"ce-plugins-2026-09-01"`

  - `"spend-limit-reads-2026-09-26"`

  - `"telemetry-destinations-2026-08-11"`

  - `"webhooks-2026-10-07"`

  - `"admin-user-sign-out-2026-10-08"`

  - `"message-threads-2026-08-12"`

  - `"analytics-usage-cost-2026-08-24"`

  - `"experimental-claude-tag-2026-10-21"`

  - `"admin-ip-allowlist-2026-10-22"`

  - `"ce-claude-code-managed-settings-2026-10-06"`

  - `"ce-connectors-2026-09-16"`

  - `"ce-project-tags-2026-10-09"`

  - `"efs-2026-10-01"`

  - `"google-managed-data-controls-2026-09-01"`

  - `"mcp-client-2026-11-21"`

  - `"platform-efs-attestation-2026-11-05"`

  - `"resumption-2026-10-08"`

  - `"thinking-display-titles-2026-12-01"`

  - `"user-profiles-billing-2026-10-01"`

#### Returns

- `BetaFederationRule object`

  Authorization rule binding an external OIDC identity to Anthropic.

  Evaluates the match conditions and mints an OAuth access token for the
  resolved target. The token is scoped to a single workspace where the rule
  is enabled; if the rule is enabled for more than one, the caller chooses
  the workspace at exchange time. For rules enabled via `workspace_ids` or
  `applies_to_all_workspaces`, the target service account must be a member
  of that workspace (it is implicitly a member of the default workspace).
  Rules carrying only the legacy `workspace_id` binding do not enforce this
  membership check.

  - `type: "federation_rule"`

    default: federation_rule

  - `id: string`

    Tagged ID of the federation rule.

  - `applies_to_all_workspaces: boolean`

    When true, this rule is enabled for every workspace in the organization (including ones created after the rule), and `workspace_ids` is ignored at exchange time.

  - `archived_at: string or null`

    If set, this rule is archived and rejects token exchange.

    format: date-time

  - `archived_by_actor_id: string or null`

    Tagged ID (`user_`/`svac_`) of the actor that archived this rule.

  - `attributes: map[string] or null`

    CEL expressions extracting named values from claims. Not yet supported; always null.

  - `created_at: string`

    When this rule was created.

    format: date-time

  - `created_by_actor_id: string or null`

    Tagged ID (`user_`/`svac_`) of the actor that created this rule.

  - `description: string or null`

    Optional free-text description.

  - `issuer_id: string`

    Tagged ID of the issuer whose tokens this rule accepts.

  - `issuer_name: string or null`

    Issuer's display name at read time.

  - `match: BetaFederationRuleMatch`

    Conditions the verified JWT must satisfy for this rule to apply. All populated matcher fields must pass.

    - `audience: optional string or null`

      Exact match against the `aud` claim (or against any of its elements, if `aud` is an array). When omitted, the JWT's `aud` must still equal Anthropic's expected audience for the issuer; setting this field overrides that default.

      maxLength: 1024

    - `claims: optional map[string] or null`

      Exact-match `{claim: value}` pairs against top-level claims. Only string-valued claims can be matched; use `condition` for non-string claims.

    - `condition: optional string or null`

      CEL expression over claims for logic the structural fields can't express. Must evaluate to a boolean and may reference only the `claims` variable; a constant-true expression (such as `true`) is rejected with 400.

      maxLength: 4096

    - `subject_prefix: optional string or null`

      Matched against the verified JWT `sub` claim. Exact match unless the value ends with `*`, in which case it is a prefix match. Example: `repo:my-org/my-repo:ref:refs/heads/main`.

      maxLength: 1024

  - `name: string`

    Admin-chosen slug identifier.

  - `oauth_scope: string`

    Space-separated OAuth scopes granted on the minted token.

  - `target: BetaServiceAccountTarget`

    What this rule targets. Check `type` before reading the other fields. Tokens minted via a rule whose target `type` is `service_account` act as that service account.

    - `type: "service_account"`

    - `service_account_id: string`

      Tagged ID of the service account to mint tokens for.

    - `service_account_name: optional string or null`

      Service account's display name at read time. Ignored on writes.

  - `token_lifetime_seconds: number`

    Lifetime in seconds of access tokens minted via this rule. Minted tokens are capped at `max(60, min(this value, 2 × remaining assertion validity))` seconds.

  - `updated_at: string`

    When this rule was last updated.

    format: date-time

  - `updated_by_actor_id: string or null`

    Tagged ID (`user_`/`svac_`) of the actor that last updated this rule.

  - `workspace_id: string or null`

    Legacy single-workspace binding. Prefer `workspace_ids` and the `/federation_rules/{federation_rule_id}/workspaces` sub-resource for managing workspace enablement.

  - `workspace_ids: array of string`

    Tagged IDs of the workspaces this rule is enabled for. May be empty for older rules that only carry the legacy `workspace_id` binding. Ignored at exchange time when `applies_to_all_workspaces` is true (the list may still be non-empty).
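
Despite its name, `match.subject_prefix` performs a prefix match only when the value ends with `*`. This minimal sketch shows that behavior locally; `subject_matches` is a hypothetical helper.

```bash
# Hypothetical helper: succeed if the JWT `sub` satisfies `subject_prefix`.
# Exact match unless the value ends with `*`.
subject_matches() {
  pattern=$1
  sub=$2
  case "$pattern" in
    *'*')
      prefix=${pattern%?}  # drop the trailing `*`
      case "$sub" in "$prefix"*) return 0 ;; esac
      return 1
      ;;
    *)
      [ "$sub" = "$pattern" ]  # exact match
      ;;
  esac
}

example_sub='repo:my-org/my-repo:ref:refs/heads/main'
subject_matches 'repo:my-org/my-repo:*' "$example_sub" && echo "match"     # match
subject_matches 'repo:my-org/my-repo:' "$example_sub" || echo "no match"   # no match
```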

#### Errors

Any method can also return the general [HTTP errors](https://platform.claude.com/docs/en/api/errors?sdk=http).

Each code below is the value of `error.details.error_code` in the response body.

- `sandbox_egress_restricted` (HTTP status 403)

  The request came from a Claude sandbox with restricted network access, and such sandboxes are not allowed to make it. Send it from outside the sandbox, or from a sandbox with unrestricted network access.

#### Example

```bash
curl https://api.anthropic.com/v1/organizations/federation_rules/$FEDERATION_RULE_ID/archive \
    -X POST \
    -H 'Content-Length: 0' \
    -H 'anthropic-version: 2026-10-21' \
    -H "Authorization: Bearer $ANTHROPIC_API_KEY"
```

##### Response (200)

```json
{
  "id": "fdrl_01SDCCSbTxrXDpWc1phhtcfK",
  "applies_to_all_workspaces": true,
  "archived_at": "2019-12-27T18:11:19.117Z",
  "archived_by_actor_id": "archived_by_actor_id",
  "attributes": {
    "foo": "string"
  },
  "created_at": "2024-10-30T23:58:27.427722Z",
  "created_by_actor_id": "created_by_actor_id",
  "description": "description",
  "issuer_id": "issuer_id",
  "issuer_name": "issuer_name",
  "match": {
    "audience": "audience",
    "claims": {
      "foo": "string"
    },
    "condition": "condition",
    "subject_prefix": "subject_prefix"
  },
  "name": "prod-deploy-pipeline",
  "oauth_scope": "oauth_scope",
  "target": {
    "service_account_id": "svac_01SDCCSbTxrXDpWc1phhtcfK",
    "type": "service_account",
    "service_account_name": "service_account_name"
  },
  "token_lifetime_seconds": 0,
  "type": "federation_rule",
  "updated_at": "2024-10-30T23:58:27.427722Z",
  "updated_by_actor_id": "updated_by_actor_id",
  "workspace_id": "workspace_id",
  "workspace_ids": [
    "string"
  ]
}
```
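
Because archiving is idempotent, the request should be safe to retry after a transient failure. This minimal sketch wraps the call with curl's `--retry` option and reads back `archived_at`. The helper names and the `ANTHROPIC_OAUTH_TOKEN` variable (an `org:admin` OAuth access token) are hypothetical, and `sed` stands in for a real JSON parser.

```bash
# Hypothetical helper: archive a rule, retrying transient failures up to 3 times.
# Assumption: ANTHROPIC_OAUTH_TOKEN holds an OAuth token with the org:admin scope.
archive_rule() {
  curl --silent --show-error --fail --retry 3 \
      "https://api.anthropic.com/v1/organizations/federation_rules/$1/archive" \
      -X POST \
      -H 'Content-Length: 0' \
      -H 'anthropic-version: 2026-10-21' \
      -H "Authorization: Bearer $ANTHROPIC_OAUTH_TOKEN"
}

# Hypothetical helper: print the "archived_at" string value read from stdin.
archived_at() {
  sed -n 's/.*"archived_at"[[:space:]]*:[[:space:]]*"\([^"]*\)".*/\1/p'
}
```

Running `archive_rule "$FEDERATION_RULE_ID" | archived_at` twice should print the same timestamp both times.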

## Organization › Federation › Rules › Workspaces

### Add Federation Rule Workspace

**POST** `/v1/organizations/federation_rules/{federation_rule_id}/workspaces`

**Requires an OAuth access token with the `org:admin` scope**, from `ant auth login --scope org:admin` or a workload identity federation rule; Admin API keys are not accepted. See [Manage WIF with the Admin API](https://platform.claude.com/docs/en/manage-claude/wif-admin-api?sdk=http).

Enable a federation rule for a workspace.

The operation is idempotent; re-enabling returns the existing enablement.
The rule and workspace must both belong to your organization. Whether the
rule's target service account is a member of this workspace is not checked
at enablement. It is checked at token exchange, which is rejected unless the
target is a member (it is implicitly a member of the default workspace).
Requests for archived rules are rejected with 400. With an OAuth token, you can
manage rules whose `oauth_scope` is `workspace:developer` or
`workspace:inference`. For other scopes, you may need a Console session. See
[Permissions and
constraints](https://platform.claude.com/docs/en/manage-claude/wif-admin-api?sdk=http#permissions-and-constraints).
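
An enablement can succeed and still fail later at token exchange, so it may help to check membership first. This minimal sketch models only the membership condition, including the exception for rules that carry only the legacy `workspace_id` binding. The `passes_membership_check` helper, the binding labels, and the workspace IDs are hypothetical.

```bash
# Hypothetical helper modeling only the exchange-time membership condition.
# Usage: passes_membership_check BINDING WORKSPACE DEFAULT_WORKSPACE [MEMBER_OF...]
# BINDING labels are assumptions: workspace_ids | all_workspaces | legacy_only
passes_membership_check() {
  binding=$1
  workspace=$2
  default_workspace=$3
  shift 3
  if [ "$binding" = "legacy_only" ]; then return 0; fi          # not enforced
  if [ "$workspace" = "$default_workspace" ]; then return 0; fi # implicit member
  for member_of in "$@"; do
    if [ "$member_of" = "$workspace" ]; then return 0; fi       # explicit member
  done
  return 1
}

passes_membership_check workspace_ids ws_a ws_default ws_a && echo "allowed"   # allowed
passes_membership_check workspace_ids ws_b ws_default ws_a || echo "rejected"  # rejected
```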

#### Path parameters

- `federation_rule_id: string`

  ID of the federation rule.

#### Headers

- `"anthropic-version": optional string`

  The version of the Claude API you want to use.

  Read more about versioning and our version history [here](https://platform.claude.com/docs/en/api/versioning?sdk=http).

- `"anthropic-beta": optional array of AnthropicBeta`

  Optional header to specify the beta version(s) you want to use.

  - `string`

  - `"computer-use-2024-10-22"`

  - `"computer-use-2025-01-24"`

  - `"output-128k-2025-02-19"`

  - `"mcp-client-2025-04-04"`

  - `"mcp-client-2025-11-20"`

  - `"dev-full-thinking-2025-05-14"`

  - `"interleaved-thinking-2025-05-14"`

  - `"code-execution-2025-05-22"`

  - `"context-1m-2025-08-07"`

  - `"context-management-2025-06-27"`

  - `"model-context-window-exceeded-2025-08-26"`

  - `"fast-mode-2026-02-01"`

  - `"output-300k-2026-03-24"`

  - `"user-profiles-2026-03-24"`

  - `"user-profiles-2026-08-18"`

  - `"user-profiles-2026-09-04"`

  - `"advisor-tool-2026-03-01"`

  - `"managed-agents-2026-04-01"`

  - `"dreaming-2026-04-21"`

  - `"thinking-token-count-2026-05-13"`

  - `"server-side-fallback-2026-06-01"`

  - `"server-side-fallback-2026-07-01"`

  - `"fallback-credit-2026-06-01"`

  - `"fallback-credit-2026-07-01"`

  - `"agent-memory-2026-07-22"`

  - `"mid-conversation-tool-changes-2026-07-01"`

  - `"compact-2026-01-12"`

  - `"computer-use-2025-11-24"`

  - `"mcp-tunnels-2026-06-22"`

  - `"structured-outputs-2025-11-13"`

  - `"task-budgets-2026-03-13"`

  - `"thinking-display-updates-2026-08-18"`

  - `"mid-conversation-output-config-2026-07-01"`

  - `"thinking-binding-controls-2026-08-01"`

  - `"mid-conversation-system-clear-at-2026-08-21"`

  - `"compact-2026-09-04"`

  - `"inline-tools-2026-09-15"`

  - `"mcp-client-2026-09-15"`

  - `"ce-plugins-2026-09-01"`

  - `"spend-limit-reads-2026-09-26"`

  - `"telemetry-destinations-2026-08-11"`

  - `"webhooks-2026-10-07"`

  - `"admin-user-sign-out-2026-10-08"`

  - `"message-threads-2026-08-12"`

  - `"analytics-usage-cost-2026-08-24"`

  - `"experimental-claude-tag-2026-10-21"`

  - `"admin-ip-allowlist-2026-10-22"`

  - `"ce-claude-code-managed-settings-2026-10-06"`

  - `"ce-connectors-2026-09-16"`

  - `"ce-project-tags-2026-10-09"`

  - `"efs-2026-10-01"`

  - `"google-managed-data-controls-2026-09-01"`

  - `"mcp-client-2026-11-21"`

  - `"platform-efs-attestation-2026-11-05"`

  - `"resumption-2026-10-08"`

  - `"thinking-display-titles-2026-12-01"`

  - `"user-profiles-billing-2026-10-01"`

#### Body parameters

- `workspace_id: string`

  Tagged ID of the workspace to enable this rule for.

#### Returns

- `BetaFederationRuleWorkspace object`

  - `type: "federation_rule_workspace"`

    default: federation_rule_workspace

  - `created_at: string`

    When this workspace was enabled for the rule.

    format: date-time

  - `created_by_actor_id: string or null`

    Tagged ID (`user_...` or `svac_...`) of the actor that enabled this workspace for the rule, if known.

  - `federation_rule_id: string`

    Tagged ID of the federation rule.

  - `workspace_id: string`

    Tagged ID of the workspace this rule is enabled for.

  - `workspace_name: string or null`

    Workspace display name. Populated when listing; null in the enable response.

#### Errors

Any method can also return the general [HTTP errors](https://platform.claude.com/docs/en/api/errors?sdk=http).

Each code below is the value of `error.details.error_code` in the response body.

- `sandbox_egress_restricted` (HTTP status 403)

  The request came from a Claude sandbox with restricted network access, and such sandboxes are not allowed to make it. Send it from outside the sandbox, or from a sandbox with unrestricted network access.

#### Example

```bash
curl https://api.anthropic.com/v1/organizations/federation_rules/$FEDERATION_RULE_ID/workspaces \
    -H 'Content-Type: application/json' \
    -H 'anthropic-version: 2026-10-21' \
    -H "Authorization: Bearer $ANTHROPIC_API_KEY" \
    -d '{
          "workspace_id": "wrkspc_01AbCdEfGhJkLmNpQrStUvWx"
        }'
```

##### Response (200)

```json
{
  "created_at": "2024-10-30T23:58:27.427722Z",
  "created_by_actor_id": "created_by_actor_id",
  "federation_rule_id": "federation_rule_id",
  "type": "federation_rule_workspace",
  "workspace_id": "workspace_id",
  "workspace_name": "workspace_name"
}
```
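
The body takes one `workspace_id`, so enabling a rule for several workspaces means one request per workspace. In this minimal sketch, `enable_rule_for_workspaces` is hypothetical, the `ANTHROPIC_AUTH_TOKEN` variable holds an `org:admin` OAuth access token, and workspace IDs are assumed to need no JSON escaping.

```bash
# Hypothetical helper: enable one rule for each workspace ID given.
# ANTHROPIC_AUTH_TOKEN holds an org:admin OAuth token.
# Assumption: workspace IDs contain no characters that need JSON escaping.
enable_rule_for_workspaces() {
  rule_id=$1
  shift
  for workspace_id in "$@"; do
    curl --silent --show-error --fail \
        "https://api.anthropic.com/v1/organizations/federation_rules/$rule_id/workspaces" \
        -H 'Content-Type: application/json' \
        -H 'anthropic-version: 2026-10-21' \
        -H "Authorization: Bearer $ANTHROPIC_AUTH_TOKEN" \
        -d "{\"workspace_id\": \"$workspace_id\"}" || return 1  # stop on first failure
    echo  # newline after each response
  done
}
```

Since re-enabling returns the existing enablement, a run that stops partway can be repeated with the same arguments.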

### List Federation Rule Workspaces

**GET** `/v1/organizations/federation_rules/{federation_rule_id}/workspaces`

**Requires an OAuth access token with the `org:admin` scope**, from `ant auth login --scope org:admin` or a workload identity federation rule; Admin API keys are not accepted. See [Manage WIF with the Admin API](https://platform.claude.com/docs/en/manage-claude/wif-admin-api?sdk=http).

List workspaces where this federation rule is enabled.

Returns all workspace enablements in a single response; the `limit` and
`page` parameters are accepted but have no effect, and `next_page` is
always `null`. Only explicit per-workspace enablements are listed; for
rules with `applies_to_all_workspaces` or a legacy single
`workspace_id`, check those fields on the rule itself.

#### Path parameters

- `federation_rule_id: string`

  ID of the federation rule.

#### Query parameters

- `limit: optional number`

  Number of results per page. Accepted but has no effect on this endpoint.

  default: 20, minimum: 1, maximum: 100

- `page: optional string`

  Opaque cursor from a previous response's `next_page`. Accepted but has no effect on this endpoint.

#### Headers

- `"anthropic-version": optional string`

  The version of the Claude API you want to use.

  Read more about versioning and our version history [here](https://platform.claude.com/docs/en/api/versioning?sdk=http).

- `"anthropic-beta": optional array of AnthropicBeta`

  Optional header to specify the beta version(s) you want to use.

  - `string`

  - `"computer-use-2024-10-22"`

  - `"computer-use-2025-01-24"`

  - `"output-128k-2025-02-19"`

  - `"mcp-client-2025-04-04"`

  - `"mcp-client-2025-11-20"`

  - `"dev-full-thinking-2025-05-14"`

  - `"interleaved-thinking-2025-05-14"`

  - `"code-execution-2025-05-22"`

  - `"context-1m-2025-08-07"`

  - `"context-management-2025-06-27"`

  - `"model-context-window-exceeded-2025-08-26"`

  - `"fast-mode-2026-02-01"`

  - `"output-300k-2026-03-24"`

  - `"user-profiles-2026-03-24"`

  - `"user-profiles-2026-08-18"`

  - `"user-profiles-2026-09-04"`

  - `"advisor-tool-2026-03-01"`

  - `"managed-agents-2026-04-01"`

  - `"dreaming-2026-04-21"`

  - `"thinking-token-count-2026-05-13"`

  - `"server-side-fallback-2026-06-01"`

  - `"server-side-fallback-2026-07-01"`

  - `"fallback-credit-2026-06-01"`

  - `"fallback-credit-2026-07-01"`

  - `"agent-memory-2026-07-22"`

  - `"mid-conversation-tool-changes-2026-07-01"`

  - `"compact-2026-01-12"`

  - `"computer-use-2025-11-24"`

  - `"mcp-tunnels-2026-06-22"`

  - `"structured-outputs-2025-11-13"`

  - `"task-budgets-2026-03-13"`

  - `"thinking-display-updates-2026-08-18"`

  - `"mid-conversation-output-config-2026-07-01"`

  - `"thinking-binding-controls-2026-08-01"`

  - `"mid-conversation-system-clear-at-2026-08-21"`

  - `"compact-2026-09-04"`

  - `"inline-tools-2026-09-15"`

  - `"mcp-client-2026-09-15"`

  - `"ce-plugins-2026-09-01"`

  - `"spend-limit-reads-2026-09-26"`

  - `"telemetry-destinations-2026-08-11"`

  - `"webhooks-2026-10-07"`

  - `"admin-user-sign-out-2026-10-08"`

  - `"message-threads-2026-08-12"`

  - `"analytics-usage-cost-2026-08-24"`

  - `"experimental-claude-tag-2026-10-21"`

  - `"admin-ip-allowlist-2026-10-22"`

  - `"ce-claude-code-managed-settings-2026-10-06"`

  - `"ce-connectors-2026-09-16"`

  - `"ce-project-tags-2026-10-09"`

  - `"efs-2026-10-01"`

  - `"google-managed-data-controls-2026-09-01"`

  - `"mcp-client-2026-11-21"`

  - `"platform-efs-attestation-2026-11-05"`

  - `"resumption-2026-10-08"`

  - `"thinking-display-titles-2026-12-01"`

  - `"user-profiles-billing-2026-10-01"`

#### Returns

- `data: array of BetaFederationRuleWorkspace`

  - `type: "federation_rule_workspace"`

    default: federation_rule_workspace

  - `created_at: string`

    When this workspace was enabled for the rule.

    format: date-time

  - `created_by_actor_id: string or null`

    Tagged ID (`user_...` or `svac_...`) of the actor that enabled this workspace for the rule, if known.

  - `federation_rule_id: string`

    Tagged ID of the federation rule.

  - `workspace_id: string`

    Tagged ID of the workspace this rule is enabled for.

  - `workspace_name: string or null`

    Workspace display name. Populated when listing; null in the enable response.

- `next_page: string or null`

  Opaque cursor for the next page; null when there are no more results. Always null for this endpoint.

#### Example

```bash
curl https://api.anthropic.com/v1/organizations/federation_rules/$FEDERATION_RULE_ID/workspaces \
    -H 'anthropic-version: 2026-10-21' \
    -H "Authorization: Bearer $ANTHROPIC_API_KEY"
```

##### Response (200)

```json
{
  "data": [
    {
      "created_at": "2024-10-30T23:58:27.427722Z",
      "created_by_actor_id": "created_by_actor_id",
      "federation_rule_id": "federation_rule_id",
      "type": "federation_rule_workspace",
      "workspace_id": "workspace_id",
      "workspace_name": "workspace_name"
    }
  ],
  "next_page": "next_page"
}
```
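
This list alone does not show every workspace a rule covers, so a full check also has to consult the rule's own fields. The following minimal sketch combines the three sources. The `rule_enabled_for` helper and the IDs are hypothetical.

```bash
# Hypothetical helper.
# Usage: rule_enabled_for WORKSPACE APPLIES_TO_ALL LEGACY_ID [LISTED_ID...]
#   APPLIES_TO_ALL: the rule's applies_to_all_workspaces ("true" or "false")
#   LEGACY_ID:      the rule's workspace_id ("" when null)
#   LISTED_ID...:   data[].workspace_id values from this endpoint
rule_enabled_for() {
  workspace=$1
  applies_to_all=$2
  legacy_id=$3
  shift 3
  if [ "$applies_to_all" = "true" ]; then return 0; fi
  # A legacy workspace_id is not in this list, so check it on the rule itself.
  if [ -n "$legacy_id" ] && [ "$legacy_id" = "$workspace" ]; then return 0; fi
  for listed_id in "$@"; do
    if [ "$listed_id" = "$workspace" ]; then return 0; fi
  done
  return 1
}

rule_enabled_for ws_a true "" && echo "enabled"            # enabled (empty list)
rule_enabled_for ws_a false "" ws_b || echo "not enabled"  # not enabled
```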

### Remove Federation Rule Workspace

**DELETE** `/v1/organizations/federation_rules/{federation_rule_id}/workspaces/{workspace_id}`

**Requires an OAuth access token with the `org:admin` scope**, from `ant auth login --scope org:admin` or a workload identity federation rule; Admin API keys are not accepted. See [Manage WIF with the Admin API](https://platform.claude.com/docs/en/manage-claude/wif-admin-api?sdk=http).

Disable a federation rule for a workspace.

Idempotent; succeeds even if the enablement was already removed. With an
OAuth token, you can manage rules whose `oauth_scope` is
`workspace:developer` or `workspace:inference`. For other scopes, you may
need a Console session. See [Permissions and
constraints](https://platform.claude.com/docs/en/manage-claude/wif-admin-api?sdk=http#permissions-and-constraints).

#### Path parameters

- `federation_rule_id: string`

  ID of the federation rule.

- `workspace_id: string`

  ID of the workspace to disable the rule for.

#### Headers

- `"anthropic-version": optional string`

  The version of the Claude API you want to use.

  Read more about versioning and our version history [here](https://platform.claude.com/docs/en/api/versioning?sdk=http).

- `"anthropic-beta": optional array of AnthropicBeta`

  Optional header to specify the beta version(s) you want to use.

  - `string`

  - `"computer-use-2024-10-22"`

  - `"computer-use-2025-01-24"`

  - `"output-128k-2025-02-19"`

  - `"mcp-client-2025-04-04"`

  - `"mcp-client-2025-11-20"`

  - `"dev-full-thinking-2025-05-14"`

  - `"interleaved-thinking-2025-05-14"`

  - `"code-execution-2025-05-22"`

  - `"context-1m-2025-08-07"`

  - `"context-management-2025-06-27"`

  - `"model-context-window-exceeded-2025-08-26"`

  - `"fast-mode-2026-02-01"`

  - `"output-300k-2026-03-24"`

  - `"user-profiles-2026-03-24"`

  - `"user-profiles-2026-08-18"`

  - `"user-profiles-2026-09-04"`

  - `"advisor-tool-2026-03-01"`

  - `"managed-agents-2026-04-01"`

  - `"dreaming-2026-04-21"`

  - `"thinking-token-count-2026-05-13"`

  - `"server-side-fallback-2026-06-01"`

  - `"server-side-fallback-2026-07-01"`

  - `"fallback-credit-2026-06-01"`

  - `"fallback-credit-2026-07-01"`

  - `"agent-memory-2026-07-22"`

  - `"mid-conversation-tool-changes-2026-07-01"`

  - `"compact-2026-01-12"`

  - `"computer-use-2025-11-24"`

  - `"mcp-tunnels-2026-06-22"`

  - `"structured-outputs-2025-11-13"`

  - `"task-budgets-2026-03-13"`

  - `"thinking-display-updates-2026-08-18"`

  - `"mid-conversation-output-config-2026-07-01"`

  - `"thinking-binding-controls-2026-08-01"`

  - `"mid-conversation-system-clear-at-2026-08-21"`

  - `"compact-2026-09-04"`

  - `"inline-tools-2026-09-15"`

  - `"mcp-client-2026-09-15"`

  - `"ce-plugins-2026-09-01"`

  - `"spend-limit-reads-2026-09-26"`

  - `"telemetry-destinations-2026-08-11"`

  - `"webhooks-2026-10-07"`

  - `"admin-user-sign-out-2026-10-08"`

  - `"message-threads-2026-08-12"`

  - `"analytics-usage-cost-2026-08-24"`

  - `"experimental-claude-tag-2026-10-21"`

  - `"admin-ip-allowlist-2026-10-22"`

  - `"ce-claude-code-managed-settings-2026-10-06"`

  - `"ce-connectors-2026-09-16"`

  - `"ce-project-tags-2026-10-09"`

  - `"efs-2026-10-01"`

  - `"google-managed-data-controls-2026-09-01"`

  - `"mcp-client-2026-11-21"`

  - `"platform-efs-attestation-2026-11-05"`

  - `"resumption-2026-10-08"`

  - `"thinking-display-titles-2026-12-01"`

  - `"user-profiles-billing-2026-10-01"`

#### Returns

- `type: "federation_rule_workspace_deleted"`

  default: federation_rule_workspace_deleted

- `federation_rule_id: string`

  Tagged ID of the federation rule.

- `workspace_id: string`

  Tagged ID of the workspace named in the delete request. Removal is idempotent.

#### Errors

Any method can also return the general [HTTP errors](https://platform.claude.com/docs/en/api/errors?sdk=http).

Each code below is the value of `error.details.error_code` in the response body.

- `sandbox_egress_restricted` (HTTP status 403)

  The request came from a Claude sandbox with restricted network access, and such sandboxes are not allowed to make it. Send it from outside the sandbox, or from a sandbox with unrestricted network access.

#### Example

```bash
curl https://api.anthropic.com/v1/organizations/federation_rules/$FEDERATION_RULE_ID/workspaces/$WORKSPACE_ID \
    -X DELETE \
    -H 'anthropic-version: 2026-10-21' \
    -H "Authorization: Bearer $ANTHROPIC_API_KEY"
```

##### Response (200)

```json
{
  "federation_rule_id": "federation_rule_id",
  "type": "federation_rule_workspace_deleted",
  "workspace_id": "workspace_id"
}
```
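
The add and remove endpoints can be combined to move a rule between workspaces. This minimal sketch enables the new workspace first and removes the old one only if that succeeds. The `move_rule` helper is hypothetical, and the `ANTHROPIC_AUTH_TOKEN` variable holds an `org:admin` OAuth access token.

```bash
# Hypothetical helper. Usage: move_rule RULE_ID FROM_WORKSPACE TO_WORKSPACE
# ANTHROPIC_AUTH_TOKEN holds an OAuth token with the org:admin scope.
move_rule() {
  base="https://api.anthropic.com/v1/organizations/federation_rules/$1/workspaces"

  # Enable the destination first; skip the removal if this fails.
  curl --silent --show-error --fail "$base" \
      -H 'Content-Type: application/json' \
      -H 'anthropic-version: 2026-10-21' \
      -H "Authorization: Bearer $ANTHROPIC_AUTH_TOKEN" \
      -d "{\"workspace_id\": \"$3\"}" || return 1

  # Then disable the source workspace.
  curl --silent --show-error --fail "$base/$2" \
      -X DELETE \
      -H 'anthropic-version: 2026-10-21' \
      -H "Authorization: Bearer $ANTHROPIC_AUTH_TOKEN"
}
```

Both calls are idempotent, so an interrupted move can be rerun as is.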

## Organization › Invites

### Create Invite

**POST** `/v1/organizations/invites`

Invite a user to join the organization by email.

On plans that draw members from a finite pool of purchased seats, the invite automatically consumes a seat from the lowest tier with availability; there is no seat-tier parameter. When no seat is free, the request fails with a 400 error rather than purchasing a seat.

#### Headers

- `"anthropic-version": optional string`

  The version of the Claude API you want to use.

  Read more about versioning and our version history [here](https://platform.claude.com/docs/en/api/versioning?sdk=http).

#### Body parameters

- `email: string`

  Email of the User to invite.

  format: email

- `role: "billing" or "claude_code_user" or "developer" or 2 more`

  Role for the invited User.

  The accepted values depend on the organization type. Console and API organizations accept `user`, `developer`, `billing`, and `claude_code_user`; `admin` cannot be assigned through the API. Claude Enterprise organizations accept `user` and `managed`; inviting with the `managed` role requires the `write:rbac_groups` scope in addition to `write:members`.

  - `"billing"`

  - `"claude_code_user"`

  - `"developer"`

  - `"managed"`

  - `"user"`

- `rbac_group_ids: optional array of string`

  RBAC group IDs to assign to the User when the Invite is accepted. A non-empty array is accepted only for a Claude Enterprise organization with RBAC groups, and requires the key to carry the `write:rbac_groups` scope.

  maxItems: 100
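
The `role` and `rbac_group_ids` constraints above depend on the organization type, so a client may want to check them before sending the request. In this minimal sketch, the `check_invite` helper and its `console` and `enterprise` labels are hypothetical, and it assumes the Enterprise organization has RBAC groups.

```bash
# Hypothetical helper. Usage: check_invite ORG_TYPE ROLE GROUP_COUNT
# ORG_TYPE labels are assumptions: "console" (Console and API organizations)
# or "enterprise" (Claude Enterprise, assumed to have RBAC groups).
check_invite() {
  if [ "$3" -gt 100 ]; then
    echo "invalid: too many rbac_group_ids"  # maxItems: 100
    return
  fi
  case "$1:$2" in
    console:user|console:developer|console:billing|console:claude_code_user)
      if [ "$3" -gt 0 ]; then
        echo "invalid: rbac_group_ids requires Claude Enterprise"
      else
        echo "ok"
      fi
      ;;
    enterprise:user|enterprise:managed)
      if [ "$2" = "managed" ] || [ "$3" -gt 0 ]; then
        echo "ok: needs write:rbac_groups"
      else
        echo "ok"
      fi
      ;;
    *)
      echo "invalid: role not accepted"
      ;;
  esac
}

check_invite console developer 0   # ok
check_invite console admin 0       # invalid: role not accepted
check_invite enterprise managed 0  # ok: needs write:rbac_groups
```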

#### Returns

- `BetaOrganizationInvite object`

  - `type: "invite"`

    Object type.

    For Invites, this is always `"invite"`.

    default: invite

  - `id: string`

    ID of the Invite.

  - `accepted_at: string or null`

    RFC 3339 datetime string indicating when the Invite was accepted, or null.

    format: date-time

  - `created_by: BetaOrganizationInviteActor or null`

    Who sent the Invite: a User, a service account, an API key or Anthropic. Null if the sender isn't recorded.

    - `BetaOrganizationInviteUserActor object`

      - `type: "user_actor"`

        Actor type. Always `"user_actor"` for a User.

        default: user_actor

      - `user_id: string`

        ID of the User who sent the Invite.

    - `BetaOrganizationInviteServiceAccountActor object`

      - `type: "service_account_actor"`

        Actor type. Always `"service_account_actor"` for a service account.

        default: service_account_actor

      - `service_account_id: string`

        ID of the service account that sent the Invite.

    - `BetaOrganizationInviteAdminAPIKeyActor object`

      - `type: "admin_api_key_actor"`

        Actor type. Always `"admin_api_key_actor"` for an Admin API key.

        default: admin_api_key_actor

      - `admin_api_key_id: string`

        ID of the Admin API key that sent the Invite.

    - `BetaOrganizationInviteAPIActor object`

      - `type: "api_actor"`

        Actor type. Always `"api_actor"` for an API key.

        default: api_actor

      - `api_key_id: string`

        ID of the API key that sent the Invite.

    - `BetaOrganizationInviteAnthropicActor object`

      - `type: "anthropic_actor"`

        Actor type. Always `"anthropic_actor"` for Anthropic staff.

        default: anthropic_actor

      - `email_address: unknown or null`

        Always null. Anthropic staff aren't named.

  - `email: string`

    Email of the User being invited.

  - `expires_at: string`

    RFC 3339 datetime string indicating when the Invite expires.

    format: date-time

  - `invited_at: string`

    RFC 3339 datetime string indicating when the Invite was created.

    format: date-time

  - `rbac_group_ids: array of string`

    RBAC group IDs recorded on the Invite (Claude Enterprise organizations), to be assigned to the User when the Invite is accepted. `[]` when none.

  - `role: BetaOrganizationRole`

    Organization role of the User.

    - `"admin"`

    - `"billing"`

    - `"claude_code_user"`

    - `"developer"`

    - `"managed"`

    - `"membership_admin"`

    - `"owner"`

    - `"primary_owner"`

    - `"user"`

  - `status: "accepted" or "deleted" or "expired" or "pending"`

    Status of the Invite.

    - `"accepted"`

    - `"deleted"`

    - `"expired"`

    - `"pending"`
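
Because `created_by` is a union of actor objects, a client has to branch on `type` before reading the ID field. A minimal sketch, assuming `jq` is installed; the function name `describe_invite_sender` and its output strings are hypothetical.

```bash
# Hypothetical helper: read one Invite object on stdin and describe its sender.
# Assumes jq is installed. The output wording is illustrative.
describe_invite_sender() {
  jq -r '
    .created_by as $a
    | if $a == null then "unknown sender"
      elif $a.type == "user_actor" then "user \($a.user_id)"
      elif $a.type == "service_account_actor" then "service account \($a.service_account_id)"
      elif $a.type == "admin_api_key_actor" then "Admin API key \($a.admin_api_key_id)"
      elif $a.type == "api_actor" then "API key \($a.api_key_id)"
      elif $a.type == "anthropic_actor" then "Anthropic staff"
      else "unrecognized actor type \($a.type)"
      end'
}
```

The final branch keeps the helper from failing if it meets an actor type that is not listed here.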

#### Errors

Any method can also return the general [HTTP errors](https://platform.claude.com/docs/en/api/errors?sdk=http).

Each code below is the value of `error.details.error_code` in the response body.

- `already_member` (HTTP status 400)

  The email address already belongs to a user in the organization. The message names the user.

- `cannot_invite_emails_with_unverified_domains` (HTTP status 400)

  The email address's domain is not one of the verified domains of the organization's parent organization.

- `email_domain_not_allowed` (HTTP status 400)

  The organization restricts invites to an allowed list of email domains, and the list is empty or does not include the email address's domain.

- `invite_already_exists` (HTTP status 400)

  A pending invite already exists for the email address. The message names the invite.

- `org_member_limit_exceeded` (HTTP status 400)

  The organization has reached the member limit that Anthropic set for it. Pending invites count toward the limit.

- `rbac_group_grants_owner_access` (HTTP status 400)

  A role attached to an RBAC Group in the request grants owner access, so this API does not add members to that group (directly or through an invite), remove its members, or delete it. Make the change in the organization's admin settings in Claude.

- `rbac_group_owner_access_unconfirmed` (HTTP status 400)

  The API could not finish checking whether an RBAC Group in the request grants owner access, so it made no change. Retrying the same request will not help. Make the change in the organization's admin settings in Claude.

- `sandbox_egress_restricted` (HTTP status 403)

  The request came from a Claude sandbox with restricted network access, and such sandboxes are not allowed to make this request. Send it from outside the sandbox, or from a sandbox with unrestricted network access.
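
One way to act on these codes is to group them by the follow-up they call for. A minimal sketch, assuming `jq` is installed; the function names and the action labels are hypothetical, and the grouping is only one reasonable choice.

```bash
# Hypothetical helper: map an error code to an illustrative action label.
invite_error_action() {
  case "$1" in
    already_member|invite_already_exists)
      echo "skip" ;;                # the user or a pending invite already exists
    cannot_invite_emails_with_unverified_domains|email_domain_not_allowed)
      echo "check-domain" ;;        # the email domain is not permitted
    org_member_limit_exceeded)
      echo "free-capacity" ;;       # pending invites count toward the limit
    rbac_group_grants_owner_access|rbac_group_owner_access_unconfirmed)
      echo "use-admin-settings" ;;  # make the change in Claude instead
    sandbox_egress_restricted)
      echo "leave-sandbox" ;;       # resend from an unrestricted network
    *)
      echo "general-error" ;;       # fall back to the general HTTP errors
  esac
}

# Hypothetical helper: read an error response body on stdin (assumes jq).
handle_invite_error() {
  invite_error_action "$(jq -r '.error.details.error_code // empty')"
}
```

A response with no `error.details.error_code` falls through to the default branch.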

#### Example

```bash
curl https://api.anthropic.com/v1/organizations/invites \
    -H 'Content-Type: application/json' \
    -H 'anthropic-version: 2026-10-21' \
    -H "Authorization: Bearer $ANTHROPIC_API_KEY" \
    -d '{
          "email": "user@example.com",
          "role": "user"
        }'
```

##### Response (200)

```json
{
  "id": "invite_015gWxCN9Hfg2QhZwTK7Mdeu",
  "accepted_at": "2019-12-27T18:11:19.117Z",
  "created_by": {
    "type": "user_actor",
    "user_id": "user_01WxYzAbCdEfGhJkMnPqRsTu"
  },
  "email": "user@example.com",
  "expires_at": "2024-11-20T23:58:27.427722Z",
  "invited_at": "2024-10-30T23:58:27.427722Z",
  "rbac_group_ids": [
    "string"
  ],
  "role": "admin",
  "status": "pending",
  "type": "invite"
}
```

### List Invites

**GET** `/v1/organizations/invites`

List the organization's invites.

#### Query parameters

- `after_id: optional string`

  ID of the object to use as a cursor for pagination. When provided, returns the page of results immediately after this object.

- `before_id: optional string`

  ID of the object to use as a cursor for pagination. When provided, returns the page of results immediately before this object.

- `email: optional string`

  Filter by the email address the Invite was sent to. Matches the same way as the Users list's `email` filter (normalized, case-insensitive).

  format: email

- `limit: optional number`

  Number of items to return per page.

  Defaults to `20`. Ranges from `1` to `1000`.

  default: 20, minimum: 1, maximum: 1000

- `"roles[]": optional array of string`

  Filter to items whose `role` equals one of the supplied values. Repeat the parameter to pass several values; an item is returned if it matches any of them.

  Accepted values depend on the organization type: Console and API organizations accept `user`, `developer`, `billing`, `admin`, and `claude_code_user`; Claude Enterprise organizations accept `user`, `owner`, `primary_owner`, `membership_admin`, and `managed`.

- `"statuses[]": optional array of "accepted" or "expired" or "pending"`

  Filter by Invite status. Repeat the parameter to pass several values; an Invite is returned if it matches any of them. Omit to return `pending`, `accepted`, and `expired` Invites alike.

  - `"accepted"`

  - `"expired"`

  - `"pending"`
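
The repeatable filters are passed by naming the parameter once per value. A minimal sketch for a Console or API organization; the function name `list_invites_filtered` is hypothetical.

```bash
# Hypothetical helper: list invites, passing two statuses and two roles.
list_invites_filtered() {
  # --get moves the data fields into the query string.
  # --globoff stops curl from treating [] as a URL range pattern.
  curl -sS --get --globoff https://api.anthropic.com/v1/organizations/invites \
      -H 'anthropic-version: 2026-10-21' \
      -H "Authorization: Bearer $ANTHROPIC_API_KEY" \
      --data-urlencode 'statuses[]=pending' \
      --data-urlencode 'statuses[]=expired' \
      --data-urlencode 'roles[]=developer' \
      --data-urlencode 'roles[]=billing' \
      --data-urlencode 'limit=100'
}
```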

#### Headers

- `"anthropic-version": optional string`

  The version of the Claude API you want to use.

  Read more about versioning and our version history [here](https://platform.claude.com/docs/en/api/versioning?sdk=http).

#### Returns

- `data: array of BetaOrganizationInvite`

  - `type: "invite"`

    Object type.

    For Invites, this is always `"invite"`.

    default: invite

  - `id: string`

    ID of the Invite.

  - `accepted_at: string or null`

    RFC 3339 datetime string indicating when the Invite was accepted, or null.

    format: date-time

  - `created_by: BetaOrganizationInviteActor or null`

    Who sent the Invite: a User, a service account, an Admin API key, an API key, or Anthropic. Null if the sender isn't recorded.

    - `BetaOrganizationInviteUserActor object`

      - `type: "user_actor"`

        Actor type. Always `"user_actor"` for a User.

        default: user_actor

      - `user_id: string`

        ID of the User who sent the Invite.

    - `BetaOrganizationInviteServiceAccountActor object`

      - `type: "service_account_actor"`

        Actor type. Always `"service_account_actor"` for a service account.

        default: service_account_actor

      - `service_account_id: string`

        ID of the service account that sent the Invite.

    - `BetaOrganizationInviteAdminAPIKeyActor object`

      - `type: "admin_api_key_actor"`

        Actor type. Always `"admin_api_key_actor"` for an Admin API key.

        default: admin_api_key_actor

      - `admin_api_key_id: string`

        ID of the Admin API key that sent the Invite.

    - `BetaOrganizationInviteAPIActor object`

      - `type: "api_actor"`

        Actor type. Always `"api_actor"` for an API key.

        default: api_actor

      - `api_key_id: string`

        ID of the API key that sent the Invite.

    - `BetaOrganizationInviteAnthropicActor object`

      - `type: "anthropic_actor"`

        Actor type. Always `"anthropic_actor"` for Anthropic staff.

        default: anthropic_actor

      - `email_address: unknown or null`

        Always null. Anthropic staff aren't named.

  - `email: string`

    Email of the User being invited.

  - `expires_at: string`

    RFC 3339 datetime string indicating when the Invite expires.

    format: date-time

  - `invited_at: string`

    RFC 3339 datetime string indicating when the Invite was created.

    format: date-time

  - `rbac_group_ids: array of string`

    RBAC group IDs recorded on the Invite (Claude Enterprise organizations), to be assigned to the User when the Invite is accepted. `[]` when none.

  - `role: BetaOrganizationRole`

    Organization role of the User.

    - `"admin"`

    - `"billing"`

    - `"claude_code_user"`

    - `"developer"`

    - `"managed"`

    - `"membership_admin"`

    - `"owner"`

    - `"primary_owner"`

    - `"user"`

  - `status: "accepted" or "deleted" or "expired" or "pending"`

    Status of the Invite.

    - `"accepted"`

    - `"deleted"`

    - `"expired"`

    - `"pending"`

- `first_id: string or null`

  First ID in the `data` list. Can be used as the `before_id` for the previous page.

- `has_more: boolean`

  Indicates whether there are more results in the requested page direction.

- `last_id: string or null`

  Last ID in the `data` list. Can be used as the `after_id` for the next page.
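
Together, `has_more` and `last_id` are enough to walk forward through every page. A minimal sketch, assuming `jq` is installed; the function name `list_all_invite_ids` is hypothetical.

```bash
# Hypothetical helper: print the ID of every invite, one per line.
# Assumes jq is installed.
list_all_invite_ids() {
  local after_id="" page
  while :; do
    # after_id is sent only from the second request onward.
    page=$(curl -sS --fail --get https://api.anthropic.com/v1/organizations/invites \
        -H 'anthropic-version: 2026-10-21' \
        -H "Authorization: Bearer $ANTHROPIC_API_KEY" \
        --data-urlencode 'limit=1000' \
        ${after_id:+--data-urlencode "after_id=$after_id"}) || return 1

    printf '%s\n' "$page" | jq -r '.data[].id'

    # Stop on the last page; otherwise use last_id as the next cursor.
    [ "$(printf '%s\n' "$page" | jq -r '.has_more')" = "true" ] || break
    after_id=$(printf '%s\n' "$page" | jq -r '.last_id')
  done
}
```

Paging backward works the same way, with `first_id` passed as `before_id`.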

#### Example

```bash
curl https://api.anthropic.com/v1/organizations/invites \
    -H 'anthropic-version: 2026-10-21' \
    -H "Authorization: Bearer $ANTHROPIC_API_KEY"
```

##### Response (200)

```json
{
  "data": [
    {
      "id": "invite_015gWxCN9Hfg2QhZwTK7Mdeu",
      "accepted_at": "2019-12-27T18:11:19.117Z",
      "created_by": {
        "type": "user_actor",
        "user_id": "user_01WxYzAbCdEfGhJkMnPqRsTu"
      },
      "email": "user@example.com",
      "expires_at": "2024-11-20T23:58:27.427722Z",
      "invited_at": "2024-10-30T23:58:27.427722Z",
      "rbac_group_ids": [
        "string"
      ],
      "role": "admin",
      "status": "pending",
      "type": "invite"
    }
  ],
  "first_id": "first_id",
  "has_more": true,
  "last_id": "last_id"
}
```

### Get Invite

**GET** `/v1/organizations/invites/{invite_id}`

Retrieve an invite by ID.

#### Path parameters

- `invite_id: string`

  ID of the Invite.

#### Headers

- `"anthropic-version": optional string`

  The version of the Claude API you want to use.

  Read more about versioning and our version history [here](https://platform.claude.com/docs/en/api/versioning?sdk=http).

#### Returns

- `BetaOrganizationInvite object`

  - `type: "invite"`

    Object type.

    For Invites, this is always `"invite"`.

    default: invite

  - `id: string`

    ID of the Invite.

  - `accepted_at: string or null`

    RFC 3339 datetime string indicating when the Invite was accepted, or null.

    format: date-time

  - `created_by: BetaOrganizationInviteActor or null`

    Who sent the Invite: a User, a service account, an Admin API key, an API key, or Anthropic. Null if the sender isn't recorded.

    - `BetaOrganizationInviteUserActor object`

      - `type: "user_actor"`

        Actor type. Always `"user_actor"` for a User.

        default: user_actor

      - `user_id: string`

        ID of the User who sent the Invite.

    - `BetaOrganizationInviteServiceAccountActor object`

      - `type: "service_account_actor"`

        Actor type. Always `"service_account_actor"` for a service account.

        default: service_account_actor

      - `service_account_id: string`

        ID of the service account that sent the Invite.

    - `BetaOrganizationInviteAdminAPIKeyActor object`

      - `type: "admin_api_key_actor"`

        Actor type. Always `"admin_api_key_actor"` for an Admin API key.

        default: admin_api_key_actor

      - `admin_api_key_id: string`

        ID of the Admin API key that sent the Invite.

    - `BetaOrganizationInviteAPIActor object`

      - `type: "api_actor"`

        Actor type. Always `"api_actor"` for an API key.

        default: api_actor

      - `api_key_id: string`

        ID of the API key that sent the Invite.

    - `BetaOrganizationInviteAnthropicActor object`

      - `type: "anthropic_actor"`

        Actor type. Always `"anthropic_actor"` for Anthropic staff.

        default: anthropic_actor

      - `email_address: unknown or null`

        Always null. Anthropic staff aren't named.

  - `email: string`

    Email of the User being invited.

  - `expires_at: string`

    RFC 3339 datetime string indicating when the Invite expires.

    format: date-time

  - `invited_at: string`

    RFC 3339 datetime string indicating when the Invite was created.

    format: date-time

  - `rbac_group_ids: array of string`

    RBAC group IDs recorded on the Invite (Claude Enterprise organizations), to be assigned to the User when the Invite is accepted. `[]` when none.

  - `role: BetaOrganizationRole`

    Organization role of the User.

    - `"admin"`

    - `"billing"`

    - `"claude_code_user"`

    - `"developer"`

    - `"managed"`

    - `"membership_admin"`

    - `"owner"`

    - `"primary_owner"`

    - `"user"`

  - `status: "accepted" or "deleted" or "expired" or "pending"`

    Status of the Invite.

    - `"accepted"`

    - `"deleted"`

    - `"expired"`

    - `"pending"`

#### Example

```bash
curl "https://api.anthropic.com/v1/organizations/invites/$INVITE_ID" \
    -H 'anthropic-version: 2026-10-21' \
    -H "Authorization: Bearer $ANTHROPIC_API_KEY"
```

##### Response (200)

```json
{
  "id": "invite_015gWxCN9Hfg2QhZwTK7Mdeu",
  "accepted_at": "2019-12-27T18:11:19.117Z",
  "created_by": {
    "type": "user_actor",
    "user_id": "user_01WxYzAbCdEfGhJkMnPqRsTu"
  },
  "email": "user@example.com",
  "expires_at": "2024-11-20T23:58:27.427722Z",
  "invited_at": "2024-10-30T23:58:27.427722Z",
  "rbac_group_ids": [
    "string"
  ],
  "role": "admin",
  "status": "pending",
  "type": "invite"
}
```

### Delete Invite

**DELETE** `/v1/organizations/invites/{invite_id}`

Delete a pending invite.

#### Path parameters

- `invite_id: string`

  ID of the Invite.

#### Headers

- `"anthropic-version": optional string`

  The version of the Claude API you want to use.

  Read more about versioning and our version history [here](https://platform.claude.com/docs/en/api/versioning?sdk=http).

#### Returns

- `type: "invite_deleted"`

  Deleted object type.

  For Invites, this is always `"invite_deleted"`.

  default: invite_deleted

- `invite_id: string`

  ID of the Invite.

- `id: string`

  **Deprecated**: Use `invite_id` instead; `id` always has the same value.

  ID of the Invite.

#### Errors

Any method can also return the general [HTTP errors](https://platform.claude.com/docs/en/api/errors?sdk=http).

Each code below is the value of `error.details.error_code` in the response body.

- `sandbox_egress_restricted` (HTTP status 403)

  The request came from a Claude sandbox with restricted network access, and such sandboxes are not allowed to make this request. Send it from outside the sandbox, or from a sandbox with unrestricted network access.

#### Example

```bash
curl "https://api.anthropic.com/v1/organizations/invites/$INVITE_ID" \
    -X DELETE \
    -H 'anthropic-version: 2026-10-21' \
    -H "Authorization: Bearer $ANTHROPIC_API_KEY"
```

##### Response (200)

```json
{
  "id": "invite_015gWxCN9Hfg2QhZwTK7Mdeu",
  "invite_id": "invite_015gWxCN9Hfg2QhZwTK7Mdeu",
  "type": "invite_deleted"
}
```
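
Since this method deletes pending invites, a script may want to check the status first and read the non-deprecated `invite_id` field from the result. A minimal sketch, assuming `jq` is installed; the function name `revoke_if_pending` is hypothetical.

```bash
# Hypothetical helper: delete an invite only when its status is "pending".
# Assumes jq is installed. Usage: revoke_if_pending INVITE_ID
revoke_if_pending() {
  local url="https://api.anthropic.com/v1/organizations/invites/$1"
  local invite invite_status result

  invite=$(curl -sS --fail "$url" \
      -H 'anthropic-version: 2026-10-21' \
      -H "Authorization: Bearer $ANTHROPIC_API_KEY") || return 1

  invite_status=$(printf '%s\n' "$invite" | jq -r '.status')
  if [ "$invite_status" != "pending" ]; then
    echo "invite $1 is $invite_status; not deleting" >&2
    return 1
  fi

  result=$(curl -sS --fail "$url" \
      -X DELETE \
      -H 'anthropic-version: 2026-10-21' \
      -H "Authorization: Bearer $ANTHROPIC_API_KEY") || return 1

  # Read invite_id; the id field is deprecated.
  printf '%s\n' "$result" | jq -r '.invite_id'
}
```

The invite can still be accepted between the two requests, so the check narrows the failure window without removing it.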

## Organization › Service Accounts

### Create Service Account

**POST** `/v1/organizations/service_accounts`

**Requires an OAuth access token with the `org:admin` scope**, from `ant auth login --scope org:admin` or a workload identity federation rule; Admin API keys are not accepted. See [Manage WIF with the Admin API](https://platform.claude.com/docs/en/manage-claude/wif-admin-api?sdk=http).

Create a service account.

A service account is a named workload identity that federation rules
target. `organization_role` is `developer` (default) or `admin`. A token
with `org:admin` scope can do only what the service account's roles allow.
To create an `admin`-role service account, you may need an interactive
credential (a user OAuth token or a Console session). See [Permissions and
constraints](https://platform.claude.com/docs/en/manage-claude/wif-admin-api?sdk=http#permissions-and-constraints).

#### Headers

- `"anthropic-version": optional string`

  The version of the Claude API you want to use.

  Read more about versioning and our version history [here](https://platform.claude.com/docs/en/api/versioning?sdk=http).

- `"anthropic-beta": optional array of AnthropicBeta`

  Optional header to specify the beta version(s) you want to use.

  - `string`

  - `"computer-use-2024-10-22"`

  - `"computer-use-2025-01-24"`

  - `"output-128k-2025-02-19"`

  - `"mcp-client-2025-04-04"`

  - `"mcp-client-2025-11-20"`

  - `"dev-full-thinking-2025-05-14"`

  - `"interleaved-thinking-2025-05-14"`

  - `"code-execution-2025-05-22"`

  - `"context-1m-2025-08-07"`

  - `"context-management-2025-06-27"`

  - `"model-context-window-exceeded-2025-08-26"`

  - `"fast-mode-2026-02-01"`

  - `"output-300k-2026-03-24"`

  - `"user-profiles-2026-03-24"`

  - `"user-profiles-2026-08-18"`

  - `"user-profiles-2026-09-04"`

  - `"advisor-tool-2026-03-01"`

  - `"managed-agents-2026-04-01"`

  - `"dreaming-2026-04-21"`

  - `"thinking-token-count-2026-05-13"`

  - `"server-side-fallback-2026-06-01"`

  - `"server-side-fallback-2026-07-01"`

  - `"fallback-credit-2026-06-01"`

  - `"fallback-credit-2026-07-01"`

  - `"agent-memory-2026-07-22"`

  - `"mid-conversation-tool-changes-2026-07-01"`

  - `"compact-2026-01-12"`

  - `"computer-use-2025-11-24"`

  - `"mcp-tunnels-2026-06-22"`

  - `"structured-outputs-2025-11-13"`

  - `"task-budgets-2026-03-13"`

  - `"thinking-display-updates-2026-08-18"`

  - `"mid-conversation-output-config-2026-07-01"`

  - `"thinking-binding-controls-2026-08-01"`

  - `"mid-conversation-system-clear-at-2026-08-21"`

  - `"compact-2026-09-04"`

  - `"inline-tools-2026-09-15"`

  - `"mcp-client-2026-09-15"`

  - `"ce-plugins-2026-09-01"`

  - `"spend-limit-reads-2026-09-26"`

  - `"telemetry-destinations-2026-08-11"`

  - `"webhooks-2026-10-07"`

  - `"admin-user-sign-out-2026-10-08"`

  - `"message-threads-2026-08-12"`

  - `"analytics-usage-cost-2026-08-24"`

  - `"experimental-claude-tag-2026-10-21"`

  - `"admin-ip-allowlist-2026-10-22"`

  - `"ce-claude-code-managed-settings-2026-10-06"`

  - `"ce-connectors-2026-09-16"`

  - `"ce-project-tags-2026-10-09"`

  - `"efs-2026-10-01"`

  - `"google-managed-data-controls-2026-09-01"`

  - `"mcp-client-2026-11-21"`

  - `"platform-efs-attestation-2026-11-05"`

  - `"resumption-2026-10-08"`

  - `"thinking-display-titles-2026-12-01"`

  - `"user-profiles-billing-2026-10-01"`

#### Body parameters

- `name: string`

  Slug identifier (lowercase letters, digits, and hyphens). Must be unique within the organization; a duplicate name returns 409.

  minLength: 1, maxLength: 255

- `description: optional string or null`

  Optional free-text description.

  maxLength: 2000

- `organization_role: optional "admin" or "developer"`

  Org-level role. Defaults to `developer`.

  - `"admin"`

  - `"developer"`
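
The constraints on `name` can be checked locally before sending a request. A minimal sketch; the function name `is_valid_service_account_name` is hypothetical.

```bash
# Hypothetical helper: succeed if the argument looks like a valid name.
# Checks for lowercase letters, digits, and hyphens, 1 to 255 characters.
is_valid_service_account_name() {
  case "$1" in
    # Reject the empty string and any character outside the allowed set.
    # The letters are spelled out so the match does not depend on the locale.
    ''|*[!abcdefghijklmnopqrstuvwxyz0123456789-]*) return 1 ;;
  esac
  [ "${#1}" -le 255 ]
}
```

Uniqueness cannot be checked this way; only the server can report a duplicate name.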

#### Returns

- `BetaServiceAccount object`

  Named non-human identity within the caller's organization.

  A service account is purely an identity: a name and an organization.
  Authorization is defined on whatever references it (federation rules).

  - `type: "service_account"`

    default: service_account

  - `id: string`

    Tagged ID of the service account.

  - `archived_at: string or null`

    When this service account was archived, or null if it is not archived.

    format: date-time

  - `archived_by_actor_id: string or null`

    Tagged ID (`user_`/`svac_`) of the actor that archived this service account.

  - `created_at: string`

    When this service account was created.

    format: date-time

  - `created_by_actor_id: string or null`

    Tagged ID (`user_`/`svac_`) of the actor that created this service account.

  - `description: string or null`

    Optional free-text description.

  - `name: string`

    Admin-chosen slug identifier.

  - `organization_role: "admin" or "developer"`

    Org-level role. A token with `org:admin` scope can do only what the service account's roles allow. Rules granting `org:admin` are managed in the Console.

    - `"admin"`

    - `"developer"`

  - `updated_at: string`

    When this service account was last updated.

    format: date-time

  - `updated_by_actor_id: string or null`

    Tagged ID (`user_`/`svac_`) of the actor that last updated this service account.

#### Errors

Any method can also return the general [HTTP errors](https://platform.claude.com/docs/en/api/errors?sdk=http).

Each code below is the value of `error.details.error_code` in the response body.

- `sandbox_egress_restricted` (HTTP status 403)

  The request came from a Claude sandbox with restricted network access, and such sandboxes are not allowed to make this request. Send it from outside the sandbox, or from a sandbox with unrestricted network access.

#### Example

```bash
curl https://api.anthropic.com/v1/organizations/service_accounts \
    -H 'Content-Type: application/json' \
    -H 'anthropic-version: 2026-10-21' \
    -H "Authorization: Bearer $ANTHROPIC_API_KEY" \
    -d '{
          "name": "ci-deploy-bot"
        }'
```

##### Response (200)

```json
{
  "id": "svac_01SDCCSbTxrXDpWc1phhtcfK",
  "archived_at": "2019-12-27T18:11:19.117Z",
  "archived_by_actor_id": "archived_by_actor_id",
  "created_at": "2024-10-30T23:58:27.427722Z",
  "created_by_actor_id": "created_by_actor_id",
  "description": "description",
  "name": "ci-deploy-bot",
  "organization_role": "admin",
  "type": "service_account",
  "updated_at": "2024-10-30T23:58:27.427722Z",
  "updated_by_actor_id": "updated_by_actor_id"
}
```
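
A provisioning script usually needs to tell a duplicate name (409) apart from other failures. A minimal sketch, assuming `jq` is installed and `ANTHROPIC_AUTH_TOKEN` holds an `org:admin` OAuth access token; the function name `create_service_account` and its exit codes are hypothetical.

```bash
# Hypothetical helper: create a developer-role service account and print its ID.
# Assumes jq. ANTHROPIC_AUTH_TOKEN holds an org:admin token.
# Usage: create_service_account NAME DESCRIPTION
create_service_account() {
  local body response http_code

  body=$(jq -nc --arg name "$1" --arg description "$2" \
    '{name: $name, description: $description, organization_role: "developer"}') || return 1

  # -w appends the HTTP status code on its own line after the response body.
  response=$(curl -sS -w '\n%{http_code}' \
      https://api.anthropic.com/v1/organizations/service_accounts \
      -H 'Content-Type: application/json' \
      -H 'anthropic-version: 2026-10-21' \
      -H "Authorization: Bearer $ANTHROPIC_AUTH_TOKEN" \
      -d "$body") || return 1
  http_code=$(printf '%s\n' "$response" | tail -n 1)

  case "$http_code" in
    200) printf '%s\n' "$response" | sed '$d' | jq -r '.id' ;;
    409) echo "name $1 is already in use" >&2; return 2 ;;
    *)   echo "request failed with HTTP $http_code" >&2; return 1 ;;
  esac
}
```

A distinct exit code for 409 lets the caller treat an existing account as a non-fatal outcome.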

### List Service Accounts

**GET** `/v1/organizations/service_accounts`

**Requires an OAuth access token with the `org:admin` scope**, from `ant auth login --scope org:admin` or a workload identity federation rule; Admin API keys are not accepted. See [Manage WIF with the Admin API](https://platform.claude.com/docs/en/manage-claude/wif-admin-api?sdk=http).

List service accounts in the caller's organization.

Results are ordered by creation time, newest first. To paginate, set `limit`
and pass each response's `next_page` cursor as `page`; set
`include_archived=true` to include archived service accounts.

#### Query parameters

- `include_archived: optional boolean`

  Include archived service accounts. Defaults to `false`.

  default: false

- `limit: optional number`

  Number of results per page.

  default: 20, minimum: 1, maximum: 100

- `page: optional string`

  Opaque cursor from a previous response's `next_page`.

#### Headers

- `"anthropic-version": optional string`

  The version of the Claude API you want to use.

  Read more about versioning and our version history [here](https://platform.claude.com/docs/en/api/versioning?sdk=http).

- `"anthropic-beta": optional array of AnthropicBeta`

  Optional header to specify the beta version(s) you want to use.

  - `string`

  - `"computer-use-2024-10-22"`

  - `"computer-use-2025-01-24"`

  - `"output-128k-2025-02-19"`

  - `"mcp-client-2025-04-04"`

  - `"mcp-client-2025-11-20"`

  - `"dev-full-thinking-2025-05-14"`

  - `"interleaved-thinking-2025-05-14"`

  - `"code-execution-2025-05-22"`

  - `"context-1m-2025-08-07"`

  - `"context-management-2025-06-27"`

  - `"model-context-window-exceeded-2025-08-26"`

  - `"fast-mode-2026-02-01"`

  - `"output-300k-2026-03-24"`

  - `"user-profiles-2026-03-24"`

  - `"user-profiles-2026-08-18"`

  - `"user-profiles-2026-09-04"`

  - `"advisor-tool-2026-03-01"`

  - `"managed-agents-2026-04-01"`

  - `"dreaming-2026-04-21"`

  - `"thinking-token-count-2026-05-13"`

  - `"server-side-fallback-2026-06-01"`

  - `"server-side-fallback-2026-07-01"`

  - `"fallback-credit-2026-06-01"`

  - `"fallback-credit-2026-07-01"`

  - `"agent-memory-2026-07-22"`

  - `"mid-conversation-tool-changes-2026-07-01"`

  - `"compact-2026-01-12"`

  - `"computer-use-2025-11-24"`

  - `"mcp-tunnels-2026-06-22"`

  - `"structured-outputs-2025-11-13"`

  - `"task-budgets-2026-03-13"`

  - `"thinking-display-updates-2026-08-18"`

  - `"mid-conversation-output-config-2026-07-01"`

  - `"thinking-binding-controls-2026-08-01"`

  - `"mid-conversation-system-clear-at-2026-08-21"`

  - `"compact-2026-09-04"`

  - `"inline-tools-2026-09-15"`

  - `"mcp-client-2026-09-15"`

  - `"ce-plugins-2026-09-01"`

  - `"spend-limit-reads-2026-09-26"`

  - `"telemetry-destinations-2026-08-11"`

  - `"webhooks-2026-10-07"`

  - `"admin-user-sign-out-2026-10-08"`

  - `"message-threads-2026-08-12"`

  - `"analytics-usage-cost-2026-08-24"`

  - `"experimental-claude-tag-2026-10-21"`

  - `"admin-ip-allowlist-2026-10-22"`

  - `"ce-claude-code-managed-settings-2026-10-06"`

  - `"ce-connectors-2026-09-16"`

  - `"ce-project-tags-2026-10-09"`

  - `"efs-2026-10-01"`

  - `"google-managed-data-controls-2026-09-01"`

  - `"mcp-client-2026-11-21"`

  - `"platform-efs-attestation-2026-11-05"`

  - `"resumption-2026-10-08"`

  - `"thinking-display-titles-2026-12-01"`

  - `"user-profiles-billing-2026-10-01"`

#### Returns

- `data: array of BetaServiceAccount`

  - `type: "service_account"`

    default: service_account

  - `id: string`

    Tagged ID of the service account.

  - `archived_at: string or null`

    When this service account was archived, or null if it is not archived.

    format: date-time

  - `archived_by_actor_id: string or null`

    Tagged ID (`user_`/`svac_`) of the actor that archived this service account.

  - `created_at: string`

    When this service account was created.

    format: date-time

  - `created_by_actor_id: string or null`

    Tagged ID (`user_`/`svac_`) of the actor that created this service account.

  - `description: string or null`

    Optional free-text description.

  - `name: string`

    Admin-chosen slug identifier.

  - `organization_role: "admin" or "developer"`

    Org-level role. A token with `org:admin` scope can do only what the service account's roles allow. Rules granting `org:admin` are managed in the Console.

    - `"admin"`

    - `"developer"`

  - `updated_at: string`

    When this service account was last updated.

    format: date-time

  - `updated_by_actor_id: string or null`

    Tagged ID (`user_`/`svac_`) of the actor that last updated this service account.

- `next_page: string or null`

  Opaque cursor for the next page, or null if there are no more results.
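
Following `next_page` until it is null visits every service account. A minimal sketch, assuming `jq` is installed and `ANTHROPIC_AUTH_TOKEN` holds an `org:admin` OAuth access token; the function name `list_all_service_accounts` is hypothetical.

```bash
# Hypothetical helper: print "ID NAME" for every service account, archived included.
# Assumes jq. ANTHROPIC_AUTH_TOKEN holds an org:admin token.
list_all_service_accounts() {
  local cursor="" page
  while :; do
    # The page parameter is sent only once a cursor is known.
    page=$(curl -sS --fail --get https://api.anthropic.com/v1/organizations/service_accounts \
        -H 'anthropic-version: 2026-10-21' \
        -H "Authorization: Bearer $ANTHROPIC_AUTH_TOKEN" \
        --data-urlencode 'include_archived=true' \
        --data-urlencode 'limit=100' \
        ${cursor:+--data-urlencode "page=$cursor"}) || return 1

    printf '%s\n' "$page" | jq -r '.data[] | "\(.id) \(.name)"'

    # A null next_page becomes an empty string, which ends the loop.
    cursor=$(printf '%s\n' "$page" | jq -r '.next_page // empty')
    [ -n "$cursor" ] || break
  done
}
```

The cursor is opaque, so the sketch URL-encodes it and passes it back without inspecting it.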

#### Example

```bash
curl https://api.anthropic.com/v1/organizations/service_accounts \
    -H 'anthropic-version: 2026-10-21' \
    -H "Authorization: Bearer $ANTHROPIC_API_KEY"
```

##### Response (200)

```json
{
  "data": [
    {
      "id": "svac_01SDCCSbTxrXDpWc1phhtcfK",
      "archived_at": "2019-12-27T18:11:19.117Z",
      "archived_by_actor_id": "archived_by_actor_id",
      "created_at": "2024-10-30T23:58:27.427722Z",
      "created_by_actor_id": "created_by_actor_id",
      "description": "description",
      "name": "ci-deploy-bot",
      "organization_role": "admin",
      "type": "service_account",
      "updated_at": "2024-10-30T23:58:27.427722Z",
      "updated_by_actor_id": "updated_by_actor_id"
    }
  ],
  "next_page": "next_page"
}
```

### Get Service Account

**GET** `/v1/organizations/service_accounts/{service_account_id}`

**Requires an OAuth access token with the `org:admin` scope**, from `ant auth login --scope org:admin` or a workload identity federation rule; Admin API keys are not accepted. See [Manage WIF with the Admin API](https://platform.claude.com/docs/en/manage-claude/wif-admin-api?sdk=http).

Retrieve a service account by its ID (`svac_...`).

#### Path parameters

- `service_account_id: string`

  ID of the service account.

#### Headers

- `"anthropic-version": optional string`

  The version of the Claude API you want to use.

  Read more about versioning and our version history [here](https://platform.claude.com/docs/en/api/versioning?sdk=http).

- `"anthropic-beta": optional array of AnthropicBeta`

  Optional header to specify the beta version(s) you want to use.

  - `string`

  - `"computer-use-2024-10-22"`

  - `"computer-use-2025-01-24"`

  - `"output-128k-2025-02-19"`

  - `"mcp-client-2025-04-04"`

  - `"mcp-client-2025-11-20"`

  - `"dev-full-thinking-2025-05-14"`

  - `"interleaved-thinking-2025-05-14"`

  - `"code-execution-2025-05-22"`

  - `"context-1m-2025-08-07"`

  - `"context-management-2025-06-27"`

  - `"model-context-window-exceeded-2025-08-26"`

  - `"fast-mode-2026-02-01"`

  - `"output-300k-2026-03-24"`

  - `"user-profiles-2026-03-24"`

  - `"user-profiles-2026-08-18"`

  - `"user-profiles-2026-09-04"`

  - `"advisor-tool-2026-03-01"`

  - `"managed-agents-2026-04-01"`

  - `"dreaming-2026-04-21"`

  - `"thinking-token-count-2026-05-13"`

  - `"server-side-fallback-2026-06-01"`

  - `"server-side-fallback-2026-07-01"`

  - `"fallback-credit-2026-06-01"`

  - `"fallback-credit-2026-07-01"`

  - `"agent-memory-2026-07-22"`

  - `"mid-conversation-tool-changes-2026-07-01"`

  - `"compact-2026-01-12"`

  - `"computer-use-2025-11-24"`

  - `"mcp-tunnels-2026-06-22"`

  - `"structured-outputs-2025-11-13"`

  - `"task-budgets-2026-03-13"`

  - `"thinking-display-updates-2026-08-18"`

  - `"mid-conversation-output-config-2026-07-01"`

  - `"thinking-binding-controls-2026-08-01"`

  - `"mid-conversation-system-clear-at-2026-08-21"`

  - `"compact-2026-09-04"`

  - `"inline-tools-2026-09-15"`

  - `"mcp-client-2026-09-15"`

  - `"ce-plugins-2026-09-01"`

  - `"spend-limit-reads-2026-09-26"`

  - `"telemetry-destinations-2026-08-11"`

  - `"webhooks-2026-10-07"`

  - `"admin-user-sign-out-2026-10-08"`

  - `"message-threads-2026-08-12"`

  - `"analytics-usage-cost-2026-08-24"`

  - `"experimental-claude-tag-2026-10-21"`

  - `"admin-ip-allowlist-2026-10-22"`

  - `"ce-claude-code-managed-settings-2026-10-06"`

  - `"ce-connectors-2026-09-16"`

  - `"ce-project-tags-2026-10-09"`

  - `"efs-2026-10-01"`

  - `"google-managed-data-controls-2026-09-01"`

  - `"mcp-client-2026-11-21"`

  - `"platform-efs-attestation-2026-11-05"`

  - `"resumption-2026-10-08"`

  - `"thinking-display-titles-2026-12-01"`

  - `"user-profiles-billing-2026-10-01"`

#### Returns

- `BetaServiceAccount object`

  Named non-human identity within the caller's organization.

  A service account is purely an identity: a name and an organization.
  Authorization is defined on whatever references it (federation rules).

  - `type: "service_account"`

    default: service_account

  - `id: string`

    Tagged ID of the service account.

  - `archived_at: string or null`

    When this service account was archived, or null if it is not archived.

    format: date-time

  - `archived_by_actor_id: string or null`

    Tagged ID (`user_`/`svac_`) of the actor that archived this service account.

  - `created_at: string`

    When this service account was created.

    format: date-time

  - `created_by_actor_id: string or null`

    Tagged ID (`user_`/`svac_`) of the actor that created this service account.

  - `description: string or null`

    Optional free-text description.

  - `name: string`

    Admin-chosen slug identifier.

  - `organization_role: "admin" or "developer"`

    Org-level role. A token with `org:admin` scope can do only what the service account's roles allow. Rules granting `org:admin` are managed in the Console.

    - `"admin"`

    - `"developer"`

  - `updated_at: string`

    When this service account was last updated.

    format: date-time

  - `updated_by_actor_id: string or null`

    Tagged ID (`user_`/`svac_`) of the actor that last updated this service account.

#### Example

```bash
curl https://api.anthropic.com/v1/organizations/service_accounts/$SERVICE_ACCOUNT_ID \
    -H 'anthropic-version: 2026-10-21' \
    -H "Authorization: Bearer $ANTHROPIC_API_KEY"
```

##### Response (200)

```json
{
  "id": "svac_01SDCCSbTxrXDpWc1phhtcfK",
  "archived_at": "2019-12-27T18:11:19.117Z",
  "archived_by_actor_id": "archived_by_actor_id",
  "created_at": "2024-10-30T23:58:27.427722Z",
  "created_by_actor_id": "created_by_actor_id",
  "description": "description",
  "name": "ci-deploy-bot",
  "organization_role": "admin",
  "type": "service_account",
  "updated_at": "2024-10-30T23:58:27.427722Z",
  "updated_by_actor_id": "updated_by_actor_id"
}
```
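
The object has no separate status field, so whether an account is archived has to be read from `archived_at`. A minimal sketch, assuming `jq` is installed and `ANTHROPIC_AUTH_TOKEN` holds an `org:admin` OAuth access token; the function name `service_account_state` and its output labels are hypothetical.

```bash
# Hypothetical helper: print "active" or "archived" for one service account.
# Assumes jq. ANTHROPIC_AUTH_TOKEN holds an org:admin token.
# Usage: service_account_state SERVICE_ACCOUNT_ID
service_account_state() {
  local account
  account=$(curl -sS --fail \
      "https://api.anthropic.com/v1/organizations/service_accounts/$1" \
      -H 'anthropic-version: 2026-10-21' \
      -H "Authorization: Bearer $ANTHROPIC_AUTH_TOKEN") || return 1

  # A non-null archived_at marks the account as archived.
  printf '%s\n' "$account" |
    jq -r 'if .archived_at == null then "active" else "archived" end'
}
```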

### Update Service Account

**POST** `/v1/organizations/service_accounts/{service_account_id}`

**Requires an OAuth access token with the `org:admin` scope**, from `ant auth login --scope org:admin` or a workload identity federation rule; Admin API keys are not accepted. See [Manage WIF with the Admin API](https://platform.claude.com/docs/en/manage-claude/wif-admin-api?sdk=http).

Update a service account.

Only `description` and `organization_role` are mutable; `name` cannot be
changed. Updating an archived service account returns 400. Setting
`organization_role` to `admin` (even when it is already `admin`) may require
an interactive credential (a user OAuth token or a Console session). See
[Permissions and
constraints](https://platform.claude.com/docs/en/manage-claude/wif-admin-api?sdk=http#permissions-and-constraints).

#### Path parameters

- `service_account_id: string`

  ID of the service account to update.

#### Headers

- `"anthropic-version": optional string`

  The version of the Claude API you want to use.

  Read more about versioning and our version history [here](https://platform.claude.com/docs/en/api/versioning?sdk=http).

- `"anthropic-beta": optional array of AnthropicBeta`

  Optional header to specify the beta version(s) you want to use.

  - `string`

  - `"computer-use-2024-10-22"`

  - `"computer-use-2025-01-24"`

  - `"output-128k-2025-02-19"`

  - `"mcp-client-2025-04-04"`

  - `"mcp-client-2025-11-20"`

  - `"dev-full-thinking-2025-05-14"`

  - `"interleaved-thinking-2025-05-14"`

  - `"code-execution-2025-05-22"`

  - `"context-1m-2025-08-07"`

  - `"context-management-2025-06-27"`

  - `"model-context-window-exceeded-2025-08-26"`

  - `"fast-mode-2026-02-01"`

  - `"output-300k-2026-03-24"`

  - `"user-profiles-2026-03-24"`

  - `"user-profiles-2026-08-18"`

  - `"user-profiles-2026-09-04"`

  - `"advisor-tool-2026-03-01"`

  - `"managed-agents-2026-04-01"`

  - `"dreaming-2026-04-21"`

  - `"thinking-token-count-2026-05-13"`

  - `"server-side-fallback-2026-06-01"`

  - `"server-side-fallback-2026-07-01"`

  - `"fallback-credit-2026-06-01"`

  - `"fallback-credit-2026-07-01"`

  - `"agent-memory-2026-07-22"`

  - `"mid-conversation-tool-changes-2026-07-01"`

  - `"compact-2026-01-12"`

  - `"computer-use-2025-11-24"`

  - `"mcp-tunnels-2026-06-22"`

  - `"structured-outputs-2025-11-13"`

  - `"task-budgets-2026-03-13"`

  - `"thinking-display-updates-2026-08-18"`

  - `"mid-conversation-output-config-2026-07-01"`

  - `"thinking-binding-controls-2026-08-01"`

  - `"mid-conversation-system-clear-at-2026-08-21"`

  - `"compact-2026-09-04"`

  - `"inline-tools-2026-09-15"`

  - `"mcp-client-2026-09-15"`

  - `"ce-plugins-2026-09-01"`

  - `"spend-limit-reads-2026-09-26"`

  - `"telemetry-destinations-2026-08-11"`

  - `"webhooks-2026-10-07"`

  - `"admin-user-sign-out-2026-10-08"`

  - `"message-threads-2026-08-12"`

  - `"analytics-usage-cost-2026-08-24"`

  - `"experimental-claude-tag-2026-10-21"`

  - `"admin-ip-allowlist-2026-10-22"`

  - `"ce-claude-code-managed-settings-2026-10-06"`

  - `"ce-connectors-2026-09-16"`

  - `"ce-project-tags-2026-10-09"`

  - `"efs-2026-10-01"`

  - `"google-managed-data-controls-2026-09-01"`

  - `"mcp-client-2026-11-21"`

  - `"platform-efs-attestation-2026-11-05"`

  - `"resumption-2026-10-08"`

  - `"thinking-display-titles-2026-12-01"`

  - `"user-profiles-billing-2026-10-01"`

#### Body parameters

- `description: optional string or null`

  Replaces the description. Omit to leave unchanged; send `null` to clear (the field is stored as an empty string).

  maxLength: 2000

- `organization_role: optional "admin" or "developer" or null`

  Replaces the org-level role. Omit or send `null` to leave unchanged.

  - `"admin"`

  - `"developer"`
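
The two body parameters treat `null` differently: it clears `description` but leaves `organization_role` unchanged. The following is a minimal sketch of two single-field updates. The function names and the `ORG_ADMIN_TOKEN` variable (assumed to hold an OAuth access token with the `org:admin` scope) are hypothetical.

```bash
# Hypothetical helper: POST a JSON body to the update endpoint.
# ORG_ADMIN_TOKEN is an assumed variable name for the org:admin OAuth token.
update_service_account() {
  local id="$1" body="$2"
  curl -sS "https://api.anthropic.com/v1/organizations/service_accounts/$id" \
      -H 'Content-Type: application/json' \
      -H 'anthropic-version: 2026-10-21' \
      -H "Authorization: Bearer $ORG_ADMIN_TOKEN" \
      -d "$body"
}

# Clear the description. organization_role is omitted, so it is unchanged.
clear_description() {
  update_service_account "$1" '{"description": null}'
}

# Set the role to developer. description is omitted, so it is unchanged.
set_developer_role() {
  update_service_account "$1" '{"organization_role": "developer"}'
}
```

For example, `clear_description "$SERVICE_ACCOUNT_ID"` sends only the `description` field. Sending one field per request avoids overwriting a value you did not mean to change.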

#### Returns

- `BetaServiceAccount object`

  Named non-human identity within the caller's organization.

  A service account is a pure identity: a name within an organization.
  Authorization is defined by the federation rules that reference it.

  - `type: "service_account"`

    default: service_account

  - `id: string`

    Tagged ID of the service account.

  - `archived_at: string or null`

    If set, this service account is archived.

    format: date-time

  - `archived_by_actor_id: string or null`

    Tagged ID (`user_`/`svac_`) of the actor that archived this service account.

  - `created_at: string`

    When this service account was created.

    format: date-time

  - `created_by_actor_id: string or null`

    Tagged ID (`user_`/`svac_`) of the actor that created this service account.

  - `description: string or null`

    Optional free-text description.

  - `name: string`

    Admin-chosen slug identifier.

  - `organization_role: "admin" or "developer"`

    Org-level role. A token with `org:admin` scope can do only what the service account's roles allow. Rules granting `org:admin` are managed in the Console.

    - `"admin"`

    - `"developer"`

  - `updated_at: string`

    When this service account was last updated.

    format: date-time

  - `updated_by_actor_id: string or null`

    Tagged ID (`user_`/`svac_`) of the actor that last updated this service account.

#### Errors

Any method can also return the general [HTTP errors](https://platform.claude.com/docs/en/api/errors?sdk=http).

Each code below is the value of `error.details.error_code` in the response body.

- `sandbox_egress_restricted` (HTTP status 403)

  The request came from a Claude sandbox with restricted network access, which is not allowed to make this request. Send it from outside the sandbox, or from a sandbox with unrestricted network access.
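
A client can branch on `error.details.error_code` rather than on message text. The sketch below uses hypothetical helper names and a sample body trimmed to that one field. It extracts the code with `sed`, which assumes the key appears once in the body; a JSON parser is the safer choice in production.

```bash
# Hypothetical helper: read a response body on stdin and print its error_code.
# Assumes "error_code" appears at most once and its value has no escaped quotes.
error_code() {
  tr -d '\n' | sed -n 's/.*"error_code"[[:space:]]*:[[:space:]]*"\([^"]*\)".*/\1/p'
}

# Hypothetical helper: map the code on stdin to a suggested next step.
explain_failure() {
  local code
  code=$(error_code)
  case "$code" in
    sandbox_egress_restricted) echo "send from outside the restricted sandbox" ;;
    "") echo "no error_code: see the general HTTP errors" ;;
    *) echo "unhandled error_code: $code" ;;
  esac
}

# Sample body (assumed, trimmed to the documented field path).
echo '{"error": {"details": {"error_code": "sandbox_egress_restricted"}}}' | explain_failure
# prints "send from outside the restricted sandbox"
```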

#### Example

```bash
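# The bearer value must be an OAuth access token with the org:admin scope.
# An empty body leaves both description and organization_role unchanged.
curl https://api.anthropic.com/v1/organizations/service_accounts/$SERVICE_ACCOUNT_ID \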
    -H 'Content-Type: application/json' \
    -H 'anthropic-version: 2026-10-21' \
    -H "Authorization: Bearer $ANTHROPIC_API_KEY" \
    -d '{}'
```

##### Response (200)

```json
{
  "id": "svac_01SDCCSbTxrXDpWc1phhtcfK",
  "archived_at": "2019-12-27T18:11:19.117Z",
  "archived_by_actor_id": "archived_by_actor_id",
  "created_at": "2024-10-30T23:58:27.427722Z",
  "created_by_actor_id": "created_by_actor_id",
  "description": "description",
  "name": "ci-deploy-bot",
  "organization_role": "admin",
  "type": "service_account",
  "updated_at": "2024-10-30T23:58:27.427722Z",
  "updated_by_actor_id": "updated_by_actor_id"
}
```

### Archive Service Account

**POST** `/v1/organizations/service_accounts/{service_account_id}/archive`

**Requires an OAuth access token with the `org:admin` scope**, from `ant auth login --scope org:admin` or a workload identity federation rule; Admin API keys are not accepted. See [Manage WIF with the Admin API](https://platform.claude.com/docs/en/manage-claude/wif-admin-api?sdk=http).

Archive a service account.

This operation is idempotent: re-archiving returns the service account with
its original `archived_at`. As with issuer archival, the request is rejected
with 400 if any live (non-archived) federation rule still targets this
service account. Archive those rules first, or change their target to
another service account.

#### Path parameters

- `service_account_id: string`

  ID of the service account to archive.

#### Headers

- `"anthropic-version": optional string`

  The version of the Claude API you want to use.

  Read more about versioning and our version history [here](https://platform.claude.com/docs/en/api/versioning?sdk=http).

- `"anthropic-beta": optional array of AnthropicBeta`

  Optional header to specify the beta version(s) you want to use.

  - `string`

  - `"computer-use-2024-10-22"`

  - `"computer-use-2025-01-24"`

  - `"output-128k-2025-02-19"`

  - `"mcp-client-2025-04-04"`

  - `"mcp-client-2025-11-20"`

  - `"dev-full-thinking-2025-05-14"`

  - `"interleaved-thinking-2025-05-14"`

  - `"code-execution-2025-05-22"`

  - `"context-1m-2025-08-07"`

  - `"context-management-2025-06-27"`

  - `"model-context-window-exceeded-2025-08-26"`

  - `"fast-mode-2026-02-01"`

  - `"output-300k-2026-03-24"`

  - `"user-profiles-2026-03-24"`

  - `"user-profiles-2026-08-18"`

  - `"user-profiles-2026-09-04"`

  - `"advisor-tool-2026-03-01"`

  - `"managed-agents-2026-04-01"`

  - `"dreaming-2026-04-21"`

  - `"thinking-token-count-2026-05-13"`

  - `"server-side-fallback-2026-06-01"`

  - `"server-side-fallback-2026-07-01"`

  - `"fallback-credit-2026-06-01"`

  - `"fallback-credit-2026-07-01"`

  - `"agent-memory-2026-07-22"`

  - `"mid-conversation-tool-changes-2026-07-01"`

  - `"compact-2026-01-12"`

  - `"computer-use-2025-11-24"`

  - `"mcp-tunnels-2026-06-22"`

  - `"structured-outputs-2025-11-13"`

  - `"task-budgets-2026-03-13"`

  - `"thinking-display-updates-2026-08-18"`

  - `"mid-conversation-output-config-2026-07-01"`

  - `"thinking-binding-controls-2026-08-01"`

  - `"mid-conversation-system-clear-at-2026-08-21"`

  - `"compact-2026-09-04"`

  - `"inline-tools-2026-09-15"`

  - `"mcp-client-2026-09-15"`

  - `"ce-plugins-2026-09-01"`

  - `"spend-limit-reads-2026-09-26"`

  - `"telemetry-destinations-2026-08-11"`

  - `"webhooks-2026-10-07"`

  - `"admin-user-sign-out-2026-10-08"`

  - `"message-threads-2026-08-12"`

  - `"analytics-usage-cost-2026-08-24"`

  - `"experimental-claude-tag-2026-10-21"`

  - `"admin-ip-allowlist-2026-10-22"`

  - `"ce-claude-code-managed-settings-2026-10-06"`

  - `"ce-connectors-2026-09-16"`

  - `"ce-project-tags-2026-10-09"`

  - `"efs-2026-10-01"`

  - `"google-managed-data-controls-2026-09-01"`

  - `"mcp-client-2026-11-21"`

  - `"platform-efs-attestation-2026-11-05"`

  - `"resumption-2026-10-08"`

  - `"thinking-display-titles-2026-12-01"`

  - `"user-profiles-billing-2026-10-01"`

#### Returns

- `BetaServiceAccount object`

  Named non-human identity within the caller's organization.

  A service account is a pure identity: a name within an organization.
  Authorization is defined by the federation rules that reference it.

  - `type: "service_account"`

    default: service_account

  - `id: string`

    Tagged ID of the service account.

  - `archived_at: string or null`

    If set, this service account is archived.

    format: date-time

  - `archived_by_actor_id: string or null`

    Tagged ID (`user_`/`svac_`) of the actor that archived this service account.

  - `created_at: string`

    When this service account was created.

    format: date-time

  - `created_by_actor_id: string or null`

    Tagged ID (`user_`/`svac_`) of the actor that created this service account.

  - `description: string or null`

    Optional free-text description.

  - `name: string`

    Admin-chosen slug identifier.

  - `organization_role: "admin" or "developer"`

    Org-level role. A token with `org:admin` scope can do only what the service account's roles allow. Rules granting `org:admin` are managed in the Console.

    - `"admin"`

    - `"developer"`

  - `updated_at: string`

    When this service account was last updated.

    format: date-time

  - `updated_by_actor_id: string or null`

    Tagged ID (`user_`/`svac_`) of the actor that last updated this service account.

#### Errors

Any method can also return the general [HTTP errors](https://platform.claude.com/docs/en/api/errors?sdk=http).

Each code below is the value of `error.details.error_code` in the response body.

- `api_key_requester_unconfirmed` (HTTP status 403)

  The API could not confirm that this request came from your organization, so it refused a change to an API key. The resulting state depends on the request:

  - If you were updating an API key, the key did not change.

  - If you were archiving a service account, it is archived, but some of its API keys are not.

  - If you were removing a user, they are still a member, but they may be signed out and some of their API keys may be turned off.

  It is safe to send the same request again. If the error continues, contact Anthropic support and give them the `request_id` from this response.

- `sandbox_egress_restricted` (HTTP status 403)

  The request came from a Claude sandbox with restricted network access, which is not allowed to make this request. Send it from outside the sandbox, or from a sandbox with unrestricted network access.
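
Because archiving is idempotent and `api_key_requester_unconfirmed` is safe to resend, a client can retry that one error and stop on any other. This is a minimal sketch; the function name, the `ORG_ADMIN_TOKEN` variable, the default of three attempts, and the linear backoff are all assumptions.

```bash
# Hypothetical helper: archive a service account, retrying only the
# api_key_requester_unconfirmed error. ORG_ADMIN_TOKEN is an assumed name.
archive_service_account() {
  local id="$1" max_attempts="${2:-3}" attempt=1 response http_status body=""
  while [ "$attempt" -le "$max_attempts" ]; do
    # -w appends the HTTP status code as the last line of output.
    response=$(curl -sS -w '\n%{http_code}' \
        "https://api.anthropic.com/v1/organizations/service_accounts/$id/archive" \
        -X POST \
        -H 'Content-Length: 0' \
        -H 'anthropic-version: 2026-10-21' \
        -H "Authorization: Bearer $ORG_ADMIN_TOKEN")
    http_status=$(printf '%s\n' "$response" | tail -n 1)
    body=$(printf '%s\n' "$response" | sed '$d')

    if [ "$http_status" = 200 ]; then
      printf '%s\n' "$body"
      return 0
    fi
    # Stop on any other failure, such as 400 for a live federation rule.
    if [ "$http_status" != 403 ] ||
        ! printf '%s' "$body" | grep -q 'api_key_requester_unconfirmed'; then
      break
    fi
    sleep "$attempt"  # assumed linear backoff: 1s, 2s, 3s
    attempt=$((attempt + 1))
  done
  # Print the last error body so its request_id is available for support.
  printf '%s\n' "$body" >&2
  return 1
}
```

A 400 is not retried because it persists until the federation rules that target the service account are archived or retargeted.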

#### Example

```bash
# The bearer value must be an OAuth access token with the org:admin scope.
curl https://api.anthropic.com/v1/organizations/service_accounts/$SERVICE_ACCOUNT_ID/archive \
    -X POST \
    -H 'Content-Length: 0' \
    -H 'anthropic-version: 2026-10-21' \
    -H "Authorization: Bearer $ANTHROPIC_API_KEY"
```

##### Response (200)

```json
{
  "id": "svac_01SDCCSbTxrXDpWc1phhtcfK",
  "archived_at": "2019-12-27T18:11:19.117Z",
  "archived_by_actor_id": "archived_by_actor_id",
  "created_at": "2024-10-30T23:58:27.427722Z",
  "created_by_actor_id": "created_by_actor_id",
  "description": "description",
  "name": "ci-deploy-bot",
  "organization_role": "admin",
  "type": "service_account",
  "updated_at": "2024-10-30T23:58:27.427722Z",
  "updated_by_actor_id": "updated_by_actor_id"
}
```

## Organization › Service Accounts › Workspaces

### Add Workspace To Service Account

**POST** `/v1/organizations/service_accounts/{service_account_id}/workspaces`

**Requires an OAuth access token with the `org:admin` scope**, from `ant auth login --scope org:admin` or a workload identity federation rule; Admin API keys are not accepted. See [Manage WIF with the Admin API](https://platform.claude.com/docs/en/manage-claude/wif-admin-api?sdk=http).

Add a service account to a workspace with the given `workspace_role`.

This endpoint mirrors `POST /workspaces/{workspace_id}/service_accounts`,
addressed from the service-account side; both create the same membership. If
the service account is already an explicit member of the workspace, its
`workspace_role` is replaced with the value supplied here. Archived
workspaces return 400. Requests to add an archived service account are
rejected.

#### Path parameters

- `service_account_id: string`

  ID of the service account.

#### Headers

- `"anthropic-version": optional string`

  The version of the Claude API you want to use.

  Read more about versioning and our version history [here](https://platform.claude.com/docs/en/api/versioning?sdk=http).

- `"anthropic-beta": optional array of AnthropicBeta`

  Optional header to specify the beta version(s) you want to use.

  - `string`

  - `"computer-use-2024-10-22"`

  - `"computer-use-2025-01-24"`

  - `"output-128k-2025-02-19"`

  - `"mcp-client-2025-04-04"`

  - `"mcp-client-2025-11-20"`

  - `"dev-full-thinking-2025-05-14"`

  - `"interleaved-thinking-2025-05-14"`

  - `"code-execution-2025-05-22"`

  - `"context-1m-2025-08-07"`

  - `"context-management-2025-06-27"`

  - `"model-context-window-exceeded-2025-08-26"`

  - `"fast-mode-2026-02-01"`

  - `"output-300k-2026-03-24"`

  - `"user-profiles-2026-03-24"`

  - `"user-profiles-2026-08-18"`

  - `"user-profiles-2026-09-04"`

  - `"advisor-tool-2026-03-01"`

  - `"managed-agents-2026-04-01"`

  - `"dreaming-2026-04-21"`

  - `"thinking-token-count-2026-05-13"`

  - `"server-side-fallback-2026-06-01"`

  - `"server-side-fallback-2026-07-01"`

  - `"fallback-credit-2026-06-01"`

  - `"fallback-credit-2026-07-01"`

  - `"agent-memory-2026-07-22"`

  - `"mid-conversation-tool-changes-2026-07-01"`

  - `"compact-2026-01-12"`

  - `"computer-use-2025-11-24"`

  - `"mcp-tunnels-2026-06-22"`

  - `"structured-outputs-2025-11-13"`

  - `"task-budgets-2026-03-13"`

  - `"thinking-display-updates-2026-08-18"`

  - `"mid-conversation-output-config-2026-07-01"`

  - `"thinking-binding-controls-2026-08-01"`

  - `"mid-conversation-system-clear-at-2026-08-21"`

  - `"compact-2026-09-04"`

  - `"inline-tools-2026-09-15"`

  - `"mcp-client-2026-09-15"`

  - `"ce-plugins-2026-09-01"`

  - `"spend-limit-reads-2026-09-26"`

  - `"telemetry-destinations-2026-08-11"`

  - `"webhooks-2026-10-07"`

  - `"admin-user-sign-out-2026-10-08"`

  - `"message-threads-2026-08-12"`

  - `"analytics-usage-cost-2026-08-24"`

  - `"experimental-claude-tag-2026-10-21"`

  - `"admin-ip-allowlist-2026-10-22"`

  - `"ce-claude-code-managed-settings-2026-10-06"`

  - `"ce-connectors-2026-09-16"`

  - `"ce-project-tags-2026-10-09"`

  - `"efs-2026-10-01"`

  - `"google-managed-data-controls-2026-09-01"`

  - `"mcp-client-2026-11-21"`

  - `"platform-efs-attestation-2026-11-05"`

  - `"resumption-2026-10-08"`

  - `"thinking-display-titles-2026-12-01"`

  - `"user-profiles-billing-2026-10-01"`

#### Body parameters

- `workspace_id: string`

  Tagged workspace ID to add the service account to.

- `workspace_role: BetaNoBillingWorkspaceRole`

  Role to assign to the service account in this workspace.

  - `"workspace_admin"`

  - `"workspace_developer"`

  - `"workspace_restricted_developer"`

  - `"workspace_user"`
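
Because an existing explicit membership has its role replaced, one call can both add a service account and change its role. The sketch below also checks the role against the four accepted values before sending, since `workspace_billing` is not available to service accounts. The function name and the `ORG_ADMIN_TOKEN` variable are hypothetical.

```bash
# Hypothetical helper: add the membership, or replace its role if it exists.
# ORG_ADMIN_TOKEN is an assumed variable name for the org:admin OAuth token.
set_workspace_role() {
  local service_account_id="$1" workspace_id="$2" role="$3"

  # Reject anything outside BetaNoBillingWorkspaceRole before calling the API.
  case "$role" in
    workspace_admin|workspace_developer|workspace_restricted_developer|workspace_user) ;;
    *) echo "unsupported role: $role" >&2; return 1 ;;
  esac

  curl -sS "https://api.anthropic.com/v1/organizations/service_accounts/$service_account_id/workspaces" \
      -H 'Content-Type: application/json' \
      -H 'anthropic-version: 2026-10-21' \
      -H "Authorization: Bearer $ORG_ADMIN_TOKEN" \
      -d "{\"workspace_id\": \"$workspace_id\", \"workspace_role\": \"$role\"}"
}
```

For example, `set_workspace_role "$SERVICE_ACCOUNT_ID" "$WORKSPACE_ID" workspace_developer` sends the request, while passing `workspace_billing` fails locally.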

#### Returns

- `BetaServiceAccountWorkspaceMember object`

  - `type: "service_account_workspace_member"`

    default: service_account_workspace_member

  - `created_by_actor_id: string or null`

    Tagged ID (`user_...`/`svac_...`) of the actor who created this membership.

  - `implicit: boolean or null`

    True when this is the implicit default-workspace membership every service account has when no explicit membership exists. Implicit memberships have role `workspace_user` and cannot be removed.

  - `service_account_id: string`

    Tagged service account ID (`svac_...`).

  - `workspace_id: string`

    Tagged workspace ID (`wrkspc_...`).

  - `workspace_role: BetaWorkspaceRole`

    Role of the service account in this workspace. Service accounts cannot hold the `workspace_billing` role.

    - `"workspace_admin"`

    - `"workspace_billing"`

    - `"workspace_developer"`

    - `"workspace_restricted_developer"`

    - `"workspace_user"`

#### Errors

Any method can also return the general [HTTP errors](https://platform.claude.com/docs/en/api/errors?sdk=http).

Each code below is the value of `error.details.error_code` in the response body.

- `sandbox_egress_restricted` (HTTP status 403)

  The request came from a Claude sandbox with restricted network access, which is not allowed to make this request. Send it from outside the sandbox, or from a sandbox with unrestricted network access.

#### Example

```bash
# The bearer value must be an OAuth access token with the org:admin scope.
curl https://api.anthropic.com/v1/organizations/service_accounts/$SERVICE_ACCOUNT_ID/workspaces \
    -H 'Content-Type: application/json' \
    -H 'anthropic-version: 2026-10-21' \
    -H "Authorization: Bearer $ANTHROPIC_API_KEY" \
    -d '{
          "workspace_id": "workspace_id",
          "workspace_role": "workspace_admin"
        }'
```

##### Response (200)

```json
{
  "created_by_actor_id": "created_by_actor_id",
  "implicit": true,
  "service_account_id": "service_account_id",
  "type": "service_account_workspace_member",
  "workspace_id": "workspace_id",
  "workspace_role": "workspace_admin"
}
```

### List Workspaces For Service Account

**GET** `/v1/organizations/service_accounts/{service_account_id}/workspaces`

**Requires an OAuth access token with the `org:admin` scope**, from `ant auth login --scope org:admin` or a workload identity federation rule; Admin API keys are not accepted. See [Manage WIF with the Admin API](https://platform.claude.com/docs/en/manage-claude/wif-admin-api?sdk=http).

List the workspaces a service account is a member of.

Each entry includes the service account's `workspace_role` in that
workspace. Use `limit` and the `next_page` cursor to paginate.

When the service account has no explicit default-workspace membership, the
implicit (`implicit: true`) membership is returned as the first entry on
the first page. With `limit=1`, the first page may return up to 2 entries
(the implicit entry plus one explicit membership) so that a pagination
cursor can be derived.

Memberships are returned only while the service account is active. Without
a `page` cursor, an archived service account returns an empty list.

A `page` cursor that does not match an active membership returns a 400
invalid-request error. A cursor stops matching when the membership is
removed, the workspace is deleted, or the service account is archived.
Restart pagination from the first page to recover.
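
These pagination rules can be sketched as a loop that follows `next_page` and starts over when a cursor goes stale. The function name, the `ORG_ADMIN_TOKEN` variable, and the limit of three restarts are assumptions, and the `sed` extraction assumes the cursor contains no escaped quotes.

```bash
# Hypothetical helper: print every page body, restarting on a stale cursor.
# ORG_ADMIN_TOKEN is an assumed variable name for the org:admin OAuth token.
list_workspaces() {
  local id="$1" cursor="" restarts=0 pages response http_status body
  pages=$(mktemp)
  while :; do
    # Reuse the positional parameters for the optional page argument.
    if [ -n "$cursor" ]; then set -- --data-urlencode "page=$cursor"; else set --; fi

    # -G sends the data as a query string; -w appends the status code.
    response=$(curl -sS -G -w '\n%{http_code}' \
        "https://api.anthropic.com/v1/organizations/service_accounts/$id/workspaces" \
        --data-urlencode 'limit=100' "$@" \
        -H 'anthropic-version: 2026-10-21' \
        -H "Authorization: Bearer $ORG_ADMIN_TOKEN")
    http_status=$(printf '%s\n' "$response" | tail -n 1)
    body=$(printf '%s\n' "$response" | sed '$d')

    # Treat a 400 on a cursor request as stale: discard pages and start over.
    if [ "$http_status" = 400 ] && [ -n "$cursor" ] && [ "$restarts" -lt 3 ]; then
      cursor=""
      : > "$pages"
      restarts=$((restarts + 1))
      continue
    fi
    if [ "$http_status" != 200 ]; then
      printf '%s\n' "$body" >&2
      rm -f "$pages"
      return 1
    fi

    printf '%s\n' "$body" >> "$pages"
    # A null next_page does not match the pattern, so cursor becomes empty.
    cursor=$(printf '%s' "$body" | tr -d '\n' |
        sed -n 's/.*"next_page"[[:space:]]*:[[:space:]]*"\([^"]*\)".*/\1/p')
    [ -n "$cursor" ] || break
  done
  cat "$pages"
  rm -f "$pages"
}
```

Pages are buffered until the last one arrives, so a restart does not emit duplicate memberships.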

#### Path parameters

- `service_account_id: string`

  ID of the service account.

#### Query parameters

- `limit: optional number`

  Number of results per page.

  default: 20, minimum: 1, maximum: 100

- `page: optional string`

  Opaque cursor from a previous response's `next_page`.

#### Headers

- `"anthropic-version": optional string`

  The version of the Claude API you want to use.

  Read more about versioning and our version history [here](https://platform.claude.com/docs/en/api/versioning?sdk=http).

- `"anthropic-beta": optional array of AnthropicBeta`

  Optional header to specify the beta version(s) you want to use.

  - `string`

  - `"computer-use-2024-10-22"`

  - `"computer-use-2025-01-24"`

  - `"output-128k-2025-02-19"`

  - `"mcp-client-2025-04-04"`

  - `"mcp-client-2025-11-20"`

  - `"dev-full-thinking-2025-05-14"`

  - `"interleaved-thinking-2025-05-14"`

  - `"code-execution-2025-05-22"`

  - `"context-1m-2025-08-07"`

  - `"context-management-2025-06-27"`

  - `"model-context-window-exceeded-2025-08-26"`

  - `"fast-mode-2026-02-01"`

  - `"output-300k-2026-03-24"`

  - `"user-profiles-2026-03-24"`

  - `"user-profiles-2026-08-18"`

  - `"user-profiles-2026-09-04"`

  - `"advisor-tool-2026-03-01"`

  - `"managed-agents-2026-04-01"`

  - `"dreaming-2026-04-21"`

  - `"thinking-token-count-2026-05-13"`

  - `"server-side-fallback-2026-06-01"`

  - `"server-side-fallback-2026-07-01"`

  - `"fallback-credit-2026-06-01"`

  - `"fallback-credit-2026-07-01"`

  - `"agent-memory-2026-07-22"`

  - `"mid-conversation-tool-changes-2026-07-01"`

  - `"compact-2026-01-12"`

  - `"computer-use-2025-11-24"`

  - `"mcp-tunnels-2026-06-22"`

  - `"structured-outputs-2025-11-13"`

  - `"task-budgets-2026-03-13"`

  - `"thinking-display-updates-2026-08-18"`

  - `"mid-conversation-output-config-2026-07-01"`

  - `"thinking-binding-controls-2026-08-01"`

  - `"mid-conversation-system-clear-at-2026-08-21"`

  - `"compact-2026-09-04"`

  - `"inline-tools-2026-09-15"`

  - `"mcp-client-2026-09-15"`

  - `"ce-plugins-2026-09-01"`

  - `"spend-limit-reads-2026-09-26"`

  - `"telemetry-destinations-2026-08-11"`

  - `"webhooks-2026-10-07"`

  - `"admin-user-sign-out-2026-10-08"`

  - `"message-threads-2026-08-12"`

  - `"analytics-usage-cost-2026-08-24"`

  - `"experimental-claude-tag-2026-10-21"`

  - `"admin-ip-allowlist-2026-10-22"`

  - `"ce-claude-code-managed-settings-2026-10-06"`

  - `"ce-connectors-2026-09-16"`

  - `"ce-project-tags-2026-10-09"`

  - `"efs-2026-10-01"`

  - `"google-managed-data-controls-2026-09-01"`

  - `"mcp-client-2026-11-21"`

  - `"platform-efs-attestation-2026-11-05"`

  - `"resumption-2026-10-08"`

  - `"thinking-display-titles-2026-12-01"`

  - `"user-profiles-billing-2026-10-01"`

#### Returns

- `data: array of BetaServiceAccountWorkspaceMember`

  - `type: "service_account_workspace_member"`

    default: service_account_workspace_member

  - `created_by_actor_id: string or null`

    Tagged ID (`user_...`/`svac_...`) of the actor who created this membership.

  - `implicit: boolean or null`

    True when this is the implicit default-workspace membership every service account has when no explicit membership exists. Implicit memberships have role `workspace_user` and cannot be removed.

  - `service_account_id: string`

    Tagged service account ID (`svac_...`).

  - `workspace_id: string`

    Tagged workspace ID (`wrkspc_...`).

  - `workspace_role: BetaWorkspaceRole`

    Role of the service account in this workspace. Service accounts cannot hold the `workspace_billing` role.

    - `"workspace_admin"`

    - `"workspace_billing"`

    - `"workspace_developer"`

    - `"workspace_restricted_developer"`

    - `"workspace_user"`

- `next_page: string or null`

  Opaque cursor for the next page, or `null` if there are no more results.

#### Example

```bash
# The bearer value must be an OAuth access token with the org:admin scope.
curl https://api.anthropic.com/v1/organizations/service_accounts/$SERVICE_ACCOUNT_ID/workspaces \
    -H 'anthropic-version: 2026-10-21' \
    -H "Authorization: Bearer $ANTHROPIC_API_KEY"
```

##### Response (200)

```json
{
  "data": [
    {
      "created_by_actor_id": "created_by_actor_id",
      "implicit": true,
      "service_account_id": "service_account_id",
      "type": "service_account_workspace_member",
      "workspace_id": "workspace_id",
      "workspace_role": "workspace_admin"
    }
  ],
  "next_page": "next_page"
}
```

### Remove Workspace From Service Account

**DELETE** `/v1/organizations/service_accounts/{service_account_id}/workspaces/{workspace_id}`

**Requires an OAuth access token with the `org:admin` scope**, from `ant auth login --scope org:admin` or a workload identity federation rule; Admin API keys are not accepted. See [Manage WIF with the Admin API](https://platform.claude.com/docs/en/manage-claude/wif-admin-api?sdk=http).

Remove a service account from a workspace.

This endpoint mirrors `DELETE /workspaces/{workspace_id}/service_accounts/{service_account_id}`,
addressed from the service-account side. Removal is idempotent: it returns
200 even if the membership was already removed. Deleting the implicit
default-workspace membership returns 200 but has no effect, and the
membership persists. Deleting an explicit default-workspace membership
reverts the service account to the implicit `workspace_user` membership.
Archived workspaces return 400.
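
A 200 response therefore does not prove that the service account has left the workspace. One way to check, sketched below, is to list the first page afterward: the implicit membership is the first entry there, so finding the workspace ID means the implicit membership remains. The function name and the `ORG_ADMIN_TOKEN` variable are hypothetical, and the check assumes nothing re-adds the membership between the two calls.

```bash
# Hypothetical helper: delete the membership, then report what remains.
# ORG_ADMIN_TOKEN is an assumed variable name for the org:admin OAuth token.
remove_from_workspace() {
  local workspace_id="$2" first_page
  local base="https://api.anthropic.com/v1/organizations/service_accounts/$1/workspaces"

  # -f makes curl exit non-zero on HTTP errors, such as 400 for an archived workspace.
  curl -sSf -o /dev/null "$base/$workspace_id" \
      -X DELETE \
      -H 'anthropic-version: 2026-10-21' \
      -H "Authorization: Bearer $ORG_ADMIN_TOKEN" || return 1

  # An implicit membership, if present, is the first entry of the first page.
  first_page=$(curl -sSf "$base?limit=1" \
      -H 'anthropic-version: 2026-10-21' \
      -H "Authorization: Bearer $ORG_ADMIN_TOKEN") || return 1

  if printf '%s' "$first_page" |
      grep -Eq "\"workspace_id\"[[:space:]]*:[[:space:]]*\"$workspace_id\""; then
    echo "implicit membership remains"
  else
    echo "removed"
  fi
}
```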

#### Path parameters

- `service_account_id: string`

  ID of the service account.

- `workspace_id: string`

  ID of the workspace.

#### Headers

- `"anthropic-version": optional string`

  The version of the Claude API you want to use.

  Read more about versioning and our version history [here](https://platform.claude.com/docs/en/api/versioning?sdk=http).

- `"anthropic-beta": optional array of AnthropicBeta`

  Optional header to specify the beta version(s) you want to use.

  - `string`

  - `"computer-use-2024-10-22"`

  - `"computer-use-2025-01-24"`

  - `"output-128k-2025-02-19"`

  - `"mcp-client-2025-04-04"`

  - `"mcp-client-2025-11-20"`

  - `"dev-full-thinking-2025-05-14"`

  - `"interleaved-thinking-2025-05-14"`

  - `"code-execution-2025-05-22"`

  - `"context-1m-2025-08-07"`

  - `"context-management-2025-06-27"`

  - `"model-context-window-exceeded-2025-08-26"`

  - `"fast-mode-2026-02-01"`

  - `"output-300k-2026-03-24"`

  - `"user-profiles-2026-03-24"`

  - `"user-profiles-2026-08-18"`

  - `"user-profiles-2026-09-04"`

  - `"advisor-tool-2026-03-01"`

  - `"managed-agents-2026-04-01"`

  - `"dreaming-2026-04-21"`

  - `"thinking-token-count-2026-05-13"`

  - `"server-side-fallback-2026-06-01"`

  - `"server-side-fallback-2026-07-01"`

  - `"fallback-credit-2026-06-01"`

  - `"fallback-credit-2026-07-01"`

  - `"agent-memory-2026-07-22"`

  - `"mid-conversation-tool-changes-2026-07-01"`

  - `"compact-2026-01-12"`

  - `"computer-use-2025-11-24"`

  - `"mcp-tunnels-2026-06-22"`

  - `"structured-outputs-2025-11-13"`

  - `"task-budgets-2026-03-13"`

  - `"thinking-display-updates-2026-08-18"`

  - `"mid-conversation-output-config-2026-07-01"`

  - `"thinking-binding-controls-2026-08-01"`

  - `"mid-conversation-system-clear-at-2026-08-21"`

  - `"compact-2026-09-04"`

  - `"inline-tools-2026-09-15"`

  - `"mcp-client-2026-09-15"`

  - `"ce-plugins-2026-09-01"`

  - `"spend-limit-reads-2026-09-26"`

  - `"telemetry-destinations-2026-08-11"`

  - `"webhooks-2026-10-07"`

  - `"admin-user-sign-out-2026-10-08"`

  - `"message-threads-2026-08-12"`

  - `"analytics-usage-cost-2026-08-24"`

  - `"experimental-claude-tag-2026-10-21"`

  - `"admin-ip-allowlist-2026-10-22"`

  - `"ce-claude-code-managed-settings-2026-10-06"`

  - `"ce-connectors-2026-09-16"`

  - `"ce-project-tags-2026-10-09"`

  - `"efs-2026-10-01"`

  - `"google-managed-data-controls-2026-09-01"`

  - `"mcp-client-2026-11-21"`

  - `"platform-efs-attestation-2026-11-05"`

  - `"resumption-2026-10-08"`

  - `"thinking-display-titles-2026-12-01"`

  - `"user-profiles-billing-2026-10-01"`

#### Returns

- `type: "service_account_workspace_member_deleted"`

  default: service_account_workspace_member_deleted

- `service_account_id: string`

  Tagged service account ID (`svac_...`) named in the delete request. Removal is idempotent; see the endpoint description for the implicit-membership no-op.

- `workspace_id: string`

  Tagged workspace ID (`wrkspc_...`) named in the delete request.

#### Errors

Any method can also return the general [HTTP errors](https://platform.claude.com/docs/en/api/errors?sdk=http).

Each code below is the value of `error.details.error_code` in the response body.

- `sandbox_egress_restricted` (HTTP status 403)

  The request came from a Claude sandbox with restricted network access, which is not allowed to make this request. Send it from outside the sandbox, or from a sandbox with unrestricted network access.

#### Example

```bash
# The bearer value must be an OAuth access token with the org:admin scope.
curl https://api.anthropic.com/v1/organizations/service_accounts/$SERVICE_ACCOUNT_ID/workspaces/$WORKSPACE_ID \
    -X DELETE \
    -H 'anthropic-version: 2026-10-21' \
    -H "Authorization: Bearer $ANTHROPIC_API_KEY"
```

##### Response (200)

```json
{
  "service_account_id": "service_account_id",
  "type": "service_account_workspace_member_deleted",
  "workspace_id": "workspace_id"
}
```

## Organization › External Storage

### Create External Storage

**POST** `/v1/organizations/external_storage`

Register a bucket in the organization's own cloud account. The storage is
saved as `pending_configuration` and is verified when it is activated.

#### Headers

- `"anthropic-version": optional string`

  The version of the Claude API you want to use.

  Read more about versioning and our version history [here](https://platform.claude.com/docs/en/api/versioning?sdk=http).

- `"anthropic-beta": array of AnthropicBeta`

  This endpoint is in beta: requests must send `efs-2026-10-01` in this header.

  - `string`

  - `"computer-use-2024-10-22"`

  - `"computer-use-2025-01-24"`

  - `"output-128k-2025-02-19"`

  - `"mcp-client-2025-04-04"`

  - `"mcp-client-2025-11-20"`

  - `"dev-full-thinking-2025-05-14"`

  - `"interleaved-thinking-2025-05-14"`

  - `"code-execution-2025-05-22"`

  - `"context-1m-2025-08-07"`

  - `"context-management-2025-06-27"`

  - `"model-context-window-exceeded-2025-08-26"`

  - `"fast-mode-2026-02-01"`

  - `"output-300k-2026-03-24"`

  - `"user-profiles-2026-03-24"`

  - `"user-profiles-2026-08-18"`

  - `"user-profiles-2026-09-04"`

  - `"advisor-tool-2026-03-01"`

  - `"managed-agents-2026-04-01"`

  - `"dreaming-2026-04-21"`

  - `"thinking-token-count-2026-05-13"`

  - `"server-side-fallback-2026-06-01"`

  - `"server-side-fallback-2026-07-01"`

  - `"fallback-credit-2026-06-01"`

  - `"fallback-credit-2026-07-01"`

  - `"agent-memory-2026-07-22"`

  - `"mid-conversation-tool-changes-2026-07-01"`

  - `"compact-2026-01-12"`

  - `"computer-use-2025-11-24"`

  - `"mcp-tunnels-2026-06-22"`

  - `"structured-outputs-2025-11-13"`

  - `"task-budgets-2026-03-13"`

  - `"thinking-display-updates-2026-08-18"`

  - `"mid-conversation-output-config-2026-07-01"`

  - `"thinking-binding-controls-2026-08-01"`

  - `"mid-conversation-system-clear-at-2026-08-21"`

  - `"compact-2026-09-04"`

  - `"inline-tools-2026-09-15"`

  - `"mcp-client-2026-09-15"`

  - `"ce-plugins-2026-09-01"`

  - `"spend-limit-reads-2026-09-26"`

  - `"telemetry-destinations-2026-08-11"`

  - `"webhooks-2026-10-07"`

  - `"admin-user-sign-out-2026-10-08"`

  - `"message-threads-2026-08-12"`

  - `"analytics-usage-cost-2026-08-24"`

  - `"experimental-claude-tag-2026-10-21"`

  - `"admin-ip-allowlist-2026-10-22"`

  - `"ce-claude-code-managed-settings-2026-10-06"`

  - `"ce-connectors-2026-09-16"`

  - `"ce-project-tags-2026-10-09"`

  - `"efs-2026-10-01"`

  - `"google-managed-data-controls-2026-09-01"`

  - `"mcp-client-2026-11-21"`

  - `"platform-efs-attestation-2026-11-05"`

  - `"resumption-2026-10-08"`

  - `"thinking-display-titles-2026-12-01"`

  - `"user-profiles-billing-2026-10-01"`

#### Body parameters

- `provider_config: BetaAWSExternalStorageConfigParam or BetaGCPExternalStorageConfigParam`

  - `BetaAWSExternalStorageConfigParam object`

    An Amazon S3 bucket.

    - `type: "aws"`

    - `account_id: string`

      12-digit ID of the AWS account that owns the bucket.

    - `bucket_name: string`

      The bucket's name, without `s3://`: 3 to 63 lower-case letters, digits and hyphens, starting and ending with a letter or digit.

    - `region: string`

      The bucket's AWS region. Activating the storage fails if Anthropic can't use buckets in that region.

  - `BetaGCPExternalStorageConfigParam object`

    A Google Cloud Storage bucket.

    - `type: "gcp"`

    - `bucket_name: string`

      The bucket's name, without `gs://`: 3 to 63 lowercase letters, digits and hyphens, starting and ending with a letter or digit. It can't start with `goog` or contain `google`.

    - `project_number: string`

      Project number, not project ID, of the Google Cloud project that holds the bucket.

    - `region: string`

      The bucket's Google Cloud region, such as `us-east5`: one of the single regions that the setup guide lists. Dual-regions and multi-regions aren't supported.

- `display_name: optional string or null`

  Human-friendly display name.

  minLength: 1, maxLength: 255

- `user_profile_id: optional string or null`

  The user profile to bind the storage to. It can't be changed later. The storage can be attached only to Workspaces with this profile, and the bucket's setup must name the same ID.
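
The `provider_config` format rules above can be checked locally before you send a request. This is a minimal sketch: the function names are hypothetical, and it covers only the rules documented here, so the API may still reject a value that passes.

```bash
# Hypothetical pre-flight checks that mirror the documented provider_config rules.

# 3 to 63 lowercase letters, digits and hyphens; starts and ends with a letter or digit.
valid_bucket_name() {
  printf '%s\n' "$1" | LC_ALL=C grep -Eq '^[a-z0-9][a-z0-9-]{1,61}[a-z0-9]$'
}

# GCP adds two rules: no "goog" prefix and no "google" anywhere in the name.
valid_gcp_bucket_name() {
  valid_bucket_name "$1" || return 1
  case "$1" in
    goog* | *google*) return 1 ;;
  esac
  return 0
}

# An AWS account ID is exactly 12 digits.
valid_aws_account_id() {
  printf '%s\n' "$1" | grep -Eq '^[0-9]{12}$'
}
```

For example, `valid_bucket_name acme-safety-retention` succeeds, while `valid_bucket_name s3://acme-safety-retention` fails because of the `s3://` prefix.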

#### Returns

- `BetaExternalStorage object`

  A storage bucket in the organization's own cloud account. Anthropic writes
  inference data to it from each Workspace it is attached to.

  - `type: "external_storage"`

    default: external_storage

  - `id: string`

    The External Storage ID, which starts with `estrg_`. Through Claude Platform on AWS, storage whose `provider_config.type` is `aws` has its bucket ARN as its ID instead: `arn:<partition>:s3:::<bucket_name>`, where `<partition>` is the partition of the bucket's region.

  - `created_at: string`

    format: date-time

  - `display_name: string or null`

    Human-friendly display name. Null if none was set.

  - `provider_config: BetaAWSExternalStorageConfig or BetaGCPExternalStorageConfig`

    - `BetaAWSExternalStorageConfig object`

      An Amazon S3 bucket.

      - `type: "aws"`

        default: aws

      - `account_id: string`

        12-digit ID of the AWS account that owns the bucket.

      - `bucket_name: string`

        The bucket's name, without `s3://`.

      - `region: string`

        The bucket's AWS region.

    - `BetaGCPExternalStorageConfig object`

      A Google Cloud Storage bucket.

      - `type: "gcp"`

        default: gcp

      - `bucket_name: string`

        The bucket's name, without `gs://`.

      - `project_number: string`

        Number of the Google Cloud project that holds the bucket.

      - `region: string`

        The bucket's Google Cloud region.

  - `setup_template_version: string or null`

    The version of Anthropic's setup template that defines the IAM role names this storage was found to use at activation. Null if no version was recorded, for example when the storage isn't activated yet or isn't on S3.

  - `status: BetaPendingConfigurationExternalStorageStatus or BetaAvailableExternalStorageStatus or BetaActiveExternalStorageStatus or BetaDrainingExternalStorageStatus`

    - `BetaPendingConfigurationExternalStorageStatus object`

      The storage isn't verified yet.

      - `type: "pending_configuration"`

        default: pending_configuration

    - `BetaAvailableExternalStorageStatus object`

      The storage is verified, no Workspace has it attached, and Anthropic doesn't use
      the bucket.

      - `type: "available"`

        default: available

      - `healthy: boolean`

        Whether the bucket passed its latest recorded check. It can stay `true` after the bucket stops working, so don't use it for monitoring.

      - `last_checked_at: string`

        When the bucket's latest recorded check ran, in RFC 3339 format.

        format: date-time

    - `BetaActiveExternalStorageStatus object`

      At least one Workspace has the storage attached.

      - `type: "active"`

        default: active

      - `healthy: boolean`

        Whether the bucket passed its latest recorded check. It can stay `true` after the bucket stops working, so don't use it for monitoring.

      - `last_checked_at: string`

        When the bucket's latest recorded check ran, in RFC 3339 format.

        format: date-time

    - `BetaDrainingExternalStorageStatus object`

      No Workspace has the storage attached. A Workspace can attach it again, unless
      `removal_started` is true.

      - `type: "draining"`

        default: draining

      - `healthy: boolean`

        Whether the bucket passed its latest recorded check. It can stay `true` after the bucket stops working, so don't use it for monitoring.

      - `last_checked_at: string`

        When the bucket's latest recorded check ran, in RFC 3339 format.

        format: date-time

      - `removal_started: boolean`

        True once a delete has started removing this storage. The removal can't be undone: the storage can no longer be attached, and another delete finishes the removal.

        default: false

  - `updated_at: string`

    format: date-time

  - `user_profile_id: string or null`

    The user profile the storage is bound to, or null.
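
Because `status` is a union keyed on `status.type`, a client branches on that field and, for `draining`, also reads `removal_started`. The sketch below shows one way to do that; the function names and output strings are hypothetical, and it assumes `jq` is installed.

```bash
# Hypothetical helper: $1 is status.type, $2 is status.removal_started (draining only).
describe_status() {
  case "$1" in
    pending_configuration) echo "not verified yet" ;;
    available) echo "verified, not attached to any Workspace" ;;
    active) echo "attached to at least one Workspace" ;;
    draining)
      if [ "${2:-false}" = "true" ]; then
        echo "removal started, can't be attached"
      else
        echo "not attached, can be attached again"
      fi
      ;;
    *) echo "unknown status: $1" >&2; return 1 ;;
  esac
}

# Reads one BetaExternalStorage object on stdin (assumes jq is installed).
describe_storage() {
  json=$(cat)
  describe_status \
    "$(printf '%s' "$json" | jq -r '.status.type')" \
    "$(printf '%s' "$json" | jq -r '.status.removal_started // false')"
}
```

The sketch deliberately ignores `healthy`, since that field can stay `true` after the bucket stops working.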

#### Errors

Any method can also return the general [HTTP errors](https://platform.claude.com/docs/en/api/errors?sdk=http).

Each code below is the value of `error.details.error_code` in the response body.

- `access_transparency_required` (HTTP status 400)

  The request needs Access Transparency, which is off, and the request can't turn it on. The error's `message` says what to do next.

- `grant_required` (HTTP status 400)

  Anthropic has not approved External Storage for the organization, for the Workspace, or (when the storage is bound to a user profile) for that user profile. Contact your Anthropic account team.

- `organization_not_eligible` (HTTP status 400)

  The feature isn't offered to this organization. The error's `message` names the kind of organization or, when it names none, says to contact your Anthropic account team.

- `provider_not_allowed` (HTTP status 400)

  The request can't use External Storage on this cloud provider. The error's `message` says why.

- `unsupported_region` (HTTP status 400)

  `provider_config.region` is not a region where External Storage is available.

- `user_profile_not_found` (HTTP status 400)

  The request depends on a user profile that does not exist in the organization or is no longer active. The request either names this user profile by ID, or names a resource, such as an External Key, that is bound to it.

- `sandbox_egress_restricted` (HTTP status 403)

  The request came from a Claude sandbox with restricted network access, and such a sandbox is not allowed to make this request. Send it from outside the sandbox, or from a sandbox with unrestricted network access.

- `storage_already_registered` (HTTP status 409)

  The organization already has External Storage for this bucket that it has not deleted. List the organization's External Storage to find it.

- `authorization_check_unavailable` (HTTP status 503)

  One of the organization's approvals from Anthropic could not be read at the time of the request, so nothing was done. Retry, waiting for the `Retry-After` delay if the response gives one.
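
Of these codes, `authorization_check_unavailable` is the one documented as worth retrying. A minimal retry sketch follows. The function names, the three-attempt limit and the 2-second fallback are assumptions, as is treating `Retry-After` as a number of seconds; it also assumes `jq` is installed.

```bash
# Reads response headers on stdin and prints the delay in seconds.
# Assumption: Retry-After is a number of seconds; otherwise fall back to 2.
retry_delay() {
  tr -d '\r' | awk -F': *' '
    tolower($1) == "retry-after" && $2 ~ /^[0-9]+$/ { delay = $2 }
    END { print (delay == "" ? 2 : delay) }'
}

# Hypothetical wrapper: $1 is the JSON request body. Makes up to 3 attempts (assumed limit).
create_storage() {
  headers=$(mktemp)
  body=$(mktemp)
  for attempt in 1 2 3; do
    http_status=$(curl -sS -D "$headers" -o "$body" -w '%{http_code}' \
        https://api.anthropic.com/v1/organizations/external_storage \
        -H 'Content-Type: application/json' \
        -H 'anthropic-version: 2026-10-21' \
        -H 'anthropic-beta: efs-2026-10-01' \
        -H "Authorization: Bearer $ANTHROPIC_API_KEY" \
        -d "$1")
    code=$(jq -r '.error.details.error_code // empty' "$body" 2>/dev/null || true)
    # Stop on success, on any other error, or after the last attempt.
    if [ "$code" != "authorization_check_unavailable" ] || [ "$attempt" -eq 3 ]; then
      break
    fi
    sleep "$(retry_delay < "$headers")"
  done
  cat "$body"
  rm -f "$headers" "$body"
  [ "$http_status" = "200" ]
}
```

Repeating the request is safe in this case because the error means nothing was done.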

#### Example

```bash
curl https://api.anthropic.com/v1/organizations/external_storage \
    -H 'Content-Type: application/json' \
    -H 'anthropic-version: 2026-10-21' \
    -H 'anthropic-beta: efs-2026-10-01' \
    -H "Authorization: Bearer $ANTHROPIC_API_KEY" \
    -d '{
          "provider_config": {
            "account_id": "111122223333",
            "bucket_name": "acme-safety-retention",
            "region": "us-east-1",
            "type": "aws"
          },
          "user_profile_id": "uprof_01SDCCSbTxrXDpWc1phhtcfK"
        }'
```

##### Response (200)

```json
{
  "id": "estrg_01SDCCSbTxrXDpWc1phhtcfK",
  "created_at": "2024-10-30T23:58:27.427722Z",
  "display_name": "display_name",
  "provider_config": {
    "account_id": "111122223333",
    "bucket_name": "acme-safety-retention",
    "region": "us-east-1",
    "type": "aws"
  },
  "setup_template_version": "2",
  "status": {
    "type": "pending_configuration"
  },
  "type": "external_storage",
  "updated_at": "2024-10-30T23:58:27.427722Z",
  "user_profile_id": "uprof_01SDCCSbTxrXDpWc1phhtcfK"
}
```
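
The request above registers an S3 bucket. A Google Cloud Storage bucket uses the `gcp` variant of `provider_config` instead, sketched here from the body parameters. The function names are hypothetical, and the values are assumed to follow the documented formats, so they need no JSON escaping.

```bash
# Hypothetical helper: $1 bucket name, $2 project number (not project ID), $3 region.
# Assumption: the values follow the documented formats and need no JSON escaping.
gcp_storage_body() {
  printf '{"provider_config": {"type": "gcp", "bucket_name": "%s", "project_number": "%s", "region": "%s"}}\n' \
    "$1" "$2" "$3"
}

# Sends the create request with the body built above.
create_gcp_storage() {
  curl https://api.anthropic.com/v1/organizations/external_storage \
      -H 'Content-Type: application/json' \
      -H 'anthropic-version: 2026-10-21' \
      -H 'anthropic-beta: efs-2026-10-01' \
      -H "Authorization: Bearer $ANTHROPIC_API_KEY" \
      -d "$(gcp_storage_body "$1" "$2" "$3")"
}
```

For example, `create_gcp_storage acme-safety-retention 123456789012 us-east5`, where `123456789012` is a placeholder project number.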

#### Example (Claude Platform on AWS)

```bash
curl "https://aws-external-anthropic.$AWS_REGION.api.aws/v1/organizations/external_storage" \
    -H 'Content-Type: application/json' \
    -H 'anthropic-version: 2026-10-21' \
    -H 'anthropic-beta: efs-2026-10-01' \
    --aws-sigv4 "aws:amz:$AWS_REGION:aws-external-anthropic" \
    --user "$AWS_ACCESS_KEY_ID:$AWS_SECRET_ACCESS_KEY" \
    -H "x-amz-security-token: $AWS_SESSION_TOKEN" \
    -H "anthropic-workspace-id: $ANTHROPIC_AWS_WORKSPACE_ID" \
    -d '{
          "provider_config": {
            "account_id": "111122223333",
            "bucket_name": "acme-safety-retention",
            "region": "us-east-1",
            "type": "aws"
          },
          "user_profile_id": "uprof_01SDCCSbTxrXDpWc1phhtcfK"
        }'
```
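
The signing options in this example can be factored into one wrapper. This sketch needs curl 7.75.0 or later for `--aws-sigv4`. The name `aws_claude` is hypothetical.

```bash
# Hypothetical wrapper: $1 is the API path; remaining arguments are passed to curl.
aws_claude() {
  api_path=$1
  shift
  curl "https://aws-external-anthropic.$AWS_REGION.api.aws$api_path" \
      -H 'anthropic-version: 2026-10-21' \
      -H 'anthropic-beta: efs-2026-10-01' \
      --aws-sigv4 "aws:amz:$AWS_REGION:aws-external-anthropic" \
      --user "$AWS_ACCESS_KEY_ID:$AWS_SECRET_ACCESS_KEY" \
      -H "x-amz-security-token: $AWS_SESSION_TOKEN" \
      -H "anthropic-workspace-id: $ANTHROPIC_AWS_WORKSPACE_ID" \
      "$@"
}
```

To create storage, call `aws_claude /v1/organizations/external_storage -H 'Content-Type: application/json' -d "$BODY"`, with `$BODY` holding the JSON request body.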

### List External Storage

**GET** `/v1/organizations/external_storage`

List the organization's External Storage, newest first.

#### Query parameters

- `limit: optional number`

  Number of results per page.

  default: 20, minimum: 1, maximum: 1000

- `page: optional string`

  Opaque cursor from a previous response's `next_page`.

- `"user_profile_ids[]": optional array of string`

  Returns only External Storage bound to one of these user profile IDs (`uprof_...`). An empty entry matches storage bound to no user profile. At most 10 entries, counting repeats.

  maxItems: 10
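
The sketch below shows how `user_profile_ids[]` might be sent with curl. The function name is hypothetical, and it assumes the array is passed by repeating the parameter once per entry, with the brackets percent-encoded as `%5B%5D`.

```bash
# Hypothetical helper: each argument is a user profile ID; "" matches unbound storage.
list_storage_for_profiles() {
  if [ "$#" -gt 10 ]; then
    echo "at most 10 entries, counting repeats" >&2
    return 1
  fi
  count=$#
  # Assumption: one repeated user_profile_ids[] parameter per entry.
  for id in "$@"; do
    set -- "$@" --data-urlencode "user_profile_ids%5B%5D=$id"
  done
  shift "$count"  # drop the raw IDs, keep the curl options
  # -G moves the data into the query string of a GET request.
  curl -G https://api.anthropic.com/v1/organizations/external_storage "$@" \
      -H 'anthropic-version: 2026-10-21' \
      -H 'anthropic-beta: efs-2026-10-01' \
      -H "Authorization: Bearer $ANTHROPIC_API_KEY"
}
```

For example, `list_storage_for_profiles uprof_01SDCCSbTxrXDpWc1phhtcfK ""` asks for storage bound to that profile plus storage bound to no profile.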

#### Headers

- `"anthropic-version": optional string`

  The version of the Claude API you want to use.

  Read more about versioning and our version history [here](https://platform.claude.com/docs/en/api/versioning?sdk=http).

- `"anthropic-beta": array of AnthropicBeta`

  This endpoint is in beta: requests must send `efs-2026-10-01` in this header.

  - `string`

  - `"computer-use-2024-10-22"`

  - `"computer-use-2025-01-24"`

  - `"output-128k-2025-02-19"`

  - `"mcp-client-2025-04-04"`

  - `"mcp-client-2025-11-20"`

  - `"dev-full-thinking-2025-05-14"`

  - `"interleaved-thinking-2025-05-14"`

  - `"code-execution-2025-05-22"`

  - `"context-1m-2025-08-07"`

  - `"context-management-2025-06-27"`

  - `"model-context-window-exceeded-2025-08-26"`

  - `"fast-mode-2026-02-01"`

  - `"output-300k-2026-03-24"`

  - `"user-profiles-2026-03-24"`

  - `"user-profiles-2026-08-18"`

  - `"user-profiles-2026-09-04"`

  - `"advisor-tool-2026-03-01"`

  - `"managed-agents-2026-04-01"`

  - `"dreaming-2026-04-21"`

  - `"thinking-token-count-2026-05-13"`

  - `"server-side-fallback-2026-06-01"`

  - `"server-side-fallback-2026-07-01"`

  - `"fallback-credit-2026-06-01"`

  - `"fallback-credit-2026-07-01"`

  - `"agent-memory-2026-07-22"`

  - `"mid-conversation-tool-changes-2026-07-01"`

  - `"compact-2026-01-12"`

  - `"computer-use-2025-11-24"`

  - `"mcp-tunnels-2026-06-22"`

  - `"structured-outputs-2025-11-13"`

  - `"task-budgets-2026-03-13"`

  - `"thinking-display-updates-2026-08-18"`

  - `"mid-conversation-output-config-2026-07-01"`

  - `"thinking-binding-controls-2026-08-01"`

  - `"mid-conversation-system-clear-at-2026-08-21"`

  - `"compact-2026-09-04"`

  - `"inline-tools-2026-09-15"`

  - `"mcp-client-2026-09-15"`

  - `"ce-plugins-2026-09-01"`

  - `"spend-limit-reads-2026-09-26"`

  - `"telemetry-destinations-2026-08-11"`

  - `"webhooks-2026-10-07"`

  - `"admin-user-sign-out-2026-10-08"`

  - `"message-threads-2026-08-12"`

  - `"analytics-usage-cost-2026-08-24"`

  - `"experimental-claude-tag-2026-10-21"`

  - `"admin-ip-allowlist-2026-10-22"`

  - `"ce-claude-code-managed-settings-2026-10-06"`

  - `"ce-connectors-2026-09-16"`

  - `"ce-project-tags-2026-10-09"`

  - `"efs-2026-10-01"`

  - `"google-managed-data-controls-2026-09-01"`

  - `"mcp-client-2026-11-21"`

  - `"platform-efs-attestation-2026-11-05"`

  - `"resumption-2026-10-08"`

  - `"thinking-display-titles-2026-12-01"`

  - `"user-profiles-billing-2026-10-01"`

#### Returns

- `data: array of BetaExternalStorage`

  - `type: "external_storage"`

    default: external_storage

  - `id: string`

    The External Storage ID, which starts with `estrg_`. Through Claude Platform on AWS, storage whose `provider_config.type` is `aws` has its bucket ARN as its ID instead: `arn:<partition>:s3:::<bucket_name>`, where `<partition>` is the partition of the bucket's region.

  - `created_at: string`

    format: date-time

  - `display_name: string or null`

    Human-friendly display name. Null if none was set.

  - `provider_config: BetaAWSExternalStorageConfig or BetaGCPExternalStorageConfig`

    - `BetaAWSExternalStorageConfig object`

      An Amazon S3 bucket.

      - `type: "aws"`

        default: aws

      - `account_id: string`

        12-digit ID of the AWS account that owns the bucket.

      - `bucket_name: string`

        The bucket's name, without `s3://`.

      - `region: string`

        The bucket's AWS region.

    - `BetaGCPExternalStorageConfig object`

      A Google Cloud Storage bucket.

      - `type: "gcp"`

        default: gcp

      - `bucket_name: string`

        The bucket's name, without `gs://`.

      - `project_number: string`

        Number of the Google Cloud project that holds the bucket.

      - `region: string`

        The bucket's Google Cloud region.

  - `setup_template_version: string or null`

    The version of Anthropic's setup template that defines the IAM role names this storage was found to use at activation. Null if no version was recorded, for example when the storage isn't activated yet or isn't on S3.

  - `status: BetaPendingConfigurationExternalStorageStatus or BetaAvailableExternalStorageStatus or BetaActiveExternalStorageStatus or BetaDrainingExternalStorageStatus`

    - `BetaPendingConfigurationExternalStorageStatus object`

      The storage isn't verified yet.

      - `type: "pending_configuration"`

        default: pending_configuration

    - `BetaAvailableExternalStorageStatus object`

      The storage is verified, no Workspace has it attached, and Anthropic doesn't use
      the bucket.

      - `type: "available"`

        default: available

      - `healthy: boolean`

        Whether the bucket passed its latest recorded check. It can stay `true` after the bucket stops working, so don't use it for monitoring.

      - `last_checked_at: string`

        When the bucket's latest recorded check ran, in RFC 3339 format.

        format: date-time

    - `BetaActiveExternalStorageStatus object`

      At least one Workspace has the storage attached.

      - `type: "active"`

        default: active

      - `healthy: boolean`

        Whether the bucket passed its latest recorded check. It can stay `true` after the bucket stops working, so don't use it for monitoring.

      - `last_checked_at: string`

        When the bucket's latest recorded check ran, in RFC 3339 format.

        format: date-time

    - `BetaDrainingExternalStorageStatus object`

      No Workspace has the storage attached. A Workspace can attach it again, unless
      `removal_started` is true.

      - `type: "draining"`

        default: draining

      - `healthy: boolean`

        Whether the bucket passed its latest recorded check. It can stay `true` after the bucket stops working, so don't use it for monitoring.

      - `last_checked_at: string`

        When the bucket's latest recorded check ran, in RFC 3339 format.

        format: date-time

      - `removal_started: boolean`

        True once a delete has started removing this storage. The removal can't be undone: the storage can no longer be attached, and another delete finishes the removal.

        default: false

  - `updated_at: string`

    format: date-time

  - `user_profile_id: string or null`

    The user profile the storage is bound to, or null.

- `next_page: string or null`

  Opaque cursor for the next page, or null if there are no more results. Pass it as `?page=` to fetch the next page.

#### Example

```bash
curl https://api.anthropic.com/v1/organizations/external_storage \
    -H 'anthropic-version: 2026-10-21' \
    -H 'anthropic-beta: efs-2026-10-01' \
    -H "Authorization: Bearer $ANTHROPIC_API_KEY"
```

##### Response (200)

```json
{
  "data": [
    {
      "id": "estrg_01SDCCSbTxrXDpWc1phhtcfK",
      "created_at": "2024-10-30T23:58:27.427722Z",
      "display_name": "display_name",
      "provider_config": {
        "account_id": "111122223333",
        "bucket_name": "acme-safety-retention",
        "region": "us-east-1",
        "type": "aws"
      },
      "setup_template_version": "2",
      "status": {
        "type": "pending_configuration"
      },
      "type": "external_storage",
      "updated_at": "2024-10-30T23:58:27.427722Z",
      "user_profile_id": "uprof_01SDCCSbTxrXDpWc1phhtcfK"
    }
  ],
  "next_page": "next_page"
}
```
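
To read every page, keep passing `next_page` back as `page` until it is null. This is a minimal sketch: the function name and the page size of 100 are arbitrary choices, and it assumes `jq` is installed.

```bash
# Hypothetical helper: prints one External Storage object per line, across all pages.
list_all_storage() {
  page=""
  while :; do
    # The first request has no cursor; later ones send it URL-encoded.
    if [ -n "$page" ]; then
      set -- --data-urlencode "page=$page"
    else
      set --
    fi
    # -f makes curl fail on HTTP errors; limit=100 is an arbitrary page size.
    response=$(curl -fsS -G https://api.anthropic.com/v1/organizations/external_storage \
        -d limit=100 "$@" \
        -H 'anthropic-version: 2026-10-21' \
        -H 'anthropic-beta: efs-2026-10-01' \
        -H "Authorization: Bearer $ANTHROPIC_API_KEY") || return 1
    printf '%s' "$response" | jq -c '.data[]'
    # A null next_page becomes an empty string, which ends the loop.
    page=$(printf '%s' "$response" | jq -r '.next_page // empty')
    [ -n "$page" ] || break
  done
}
```

The cursor is opaque, so the sketch passes it back unchanged rather than parsing it.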

#### Example (Claude Platform on AWS)

```bash
curl "https://aws-external-anthropic.$AWS_REGION.api.aws/v1/organizations/external_storage" \
    -H 'anthropic-version: 2026-10-21' \
    -H 'anthropic-beta: efs-2026-10-01' \
    --aws-sigv4 "aws:amz:$AWS_REGION:aws-external-anthropic" \
    --user "$AWS_ACCESS_KEY_ID:$AWS_SECRET_ACCESS_KEY" \
    -H "x-amz-security-token: $AWS_SESSION_TOKEN" \
    -H "anthropic-workspace-id: $ANTHROPIC_AWS_WORKSPACE_ID"
```

### Get External Storage

**GET** `/v1/organizations/external_storage/{external_storage_id}`

Get one External Storage in the organization.

#### Path parameters

- `external_storage_id: string`

  The External Storage ID, which starts with `estrg_`. Through Claude Platform on AWS, storage whose `provider_config.type` is `aws` has its bucket ARN as its ID instead: `arn:<partition>:s3:::<bucket_name>`, where `<partition>` is the partition of the bucket's region.
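
On Claude Platform on AWS, the ID of S3 storage can be derived from the bucket name and region. In this sketch the function name is hypothetical, and the region-to-partition mapping covers only the `aws`, `aws-cn` and `aws-us-gov` partitions. It does not imply that External Storage is available in every such region.

```bash
# Hypothetical helper: $1 is the bucket name, $2 is the bucket's region.
aws_storage_id() {
  case "$2" in
    cn-*) partition=aws-cn ;;
    us-gov-*) partition=aws-us-gov ;;
    *) partition=aws ;;
  esac
  printf 'arn:%s:s3:::%s\n' "$partition" "$1"
}

aws_storage_id acme-safety-retention us-east-1  # prints arn:aws:s3:::acme-safety-retention
```

When you already have a response for the storage, use its `id` directly instead.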

#### Headers

- `"anthropic-version": optional string`

  The version of the Claude API you want to use.

  Read more about versioning and our version history [here](https://platform.claude.com/docs/en/api/versioning?sdk=http).

- `"anthropic-beta": array of AnthropicBeta`

  This endpoint is in beta: requests must send `efs-2026-10-01` in this header.

  - `string`

  - `"computer-use-2024-10-22"`

  - `"computer-use-2025-01-24"`

  - `"output-128k-2025-02-19"`

  - `"mcp-client-2025-04-04"`

  - `"mcp-client-2025-11-20"`

  - `"dev-full-thinking-2025-05-14"`

  - `"interleaved-thinking-2025-05-14"`

  - `"code-execution-2025-05-22"`

  - `"context-1m-2025-08-07"`

  - `"context-management-2025-06-27"`

  - `"model-context-window-exceeded-2025-08-26"`

  - `"fast-mode-2026-02-01"`

  - `"output-300k-2026-03-24"`

  - `"user-profiles-2026-03-24"`

  - `"user-profiles-2026-08-18"`

  - `"user-profiles-2026-09-04"`

  - `"advisor-tool-2026-03-01"`

  - `"managed-agents-2026-04-01"`

  - `"dreaming-2026-04-21"`

  - `"thinking-token-count-2026-05-13"`

  - `"server-side-fallback-2026-06-01"`

  - `"server-side-fallback-2026-07-01"`

  - `"fallback-credit-2026-06-01"`

  - `"fallback-credit-2026-07-01"`

  - `"agent-memory-2026-07-22"`

  - `"mid-conversation-tool-changes-2026-07-01"`

  - `"compact-2026-01-12"`

  - `"computer-use-2025-11-24"`

  - `"mcp-tunnels-2026-06-22"`

  - `"structured-outputs-2025-11-13"`

  - `"task-budgets-2026-03-13"`

  - `"thinking-display-updates-2026-08-18"`

  - `"mid-conversation-output-config-2026-07-01"`

  - `"thinking-binding-controls-2026-08-01"`

  - `"mid-conversation-system-clear-at-2026-08-21"`

  - `"compact-2026-09-04"`

  - `"inline-tools-2026-09-15"`

  - `"mcp-client-2026-09-15"`

  - `"ce-plugins-2026-09-01"`

  - `"spend-limit-reads-2026-09-26"`

  - `"telemetry-destinations-2026-08-11"`

  - `"webhooks-2026-10-07"`

  - `"admin-user-sign-out-2026-10-08"`

  - `"message-threads-2026-08-12"`

  - `"analytics-usage-cost-2026-08-24"`

  - `"experimental-claude-tag-2026-10-21"`

  - `"admin-ip-allowlist-2026-10-22"`

  - `"ce-claude-code-managed-settings-2026-10-06"`

  - `"ce-connectors-2026-09-16"`

  - `"ce-project-tags-2026-10-09"`

  - `"efs-2026-10-01"`

  - `"google-managed-data-controls-2026-09-01"`

  - `"mcp-client-2026-11-21"`

  - `"platform-efs-attestation-2026-11-05"`

  - `"resumption-2026-10-08"`

  - `"thinking-display-titles-2026-12-01"`

  - `"user-profiles-billing-2026-10-01"`

#### Returns

- `BetaExternalStorage object`

  A storage bucket in the organization's own cloud account. Anthropic writes
  inference data to it from each Workspace it is attached to.

  - `type: "external_storage"`

    default: external_storage

  - `id: string`

    The External Storage ID, which starts with `estrg_`. Through Claude Platform on AWS, storage whose `provider_config.type` is `aws` has its bucket ARN as its ID instead: `arn:<partition>:s3:::<bucket_name>`, where `<partition>` is the partition of the bucket's region.

  - `created_at: string`

    format: date-time

  - `display_name: string or null`

    Human-friendly display name. Null if none was set.

  - `provider_config: BetaAWSExternalStorageConfig or BetaGCPExternalStorageConfig`

    - `BetaAWSExternalStorageConfig object`

      An Amazon S3 bucket.

      - `type: "aws"`

        default: aws

      - `account_id: string`

        12-digit ID of the AWS account that owns the bucket.

      - `bucket_name: string`

        The bucket's name, without `s3://`.

      - `region: string`

        The bucket's AWS region.

    - `BetaGCPExternalStorageConfig object`

      A Google Cloud Storage bucket.

      - `type: "gcp"`

        default: gcp

      - `bucket_name: string`

        The bucket's name, without `gs://`.

      - `project_number: string`

        Number of the Google Cloud project that holds the bucket.

      - `region: string`

        The bucket's Google Cloud region.

  - `setup_template_version: string or null`

    The version of Anthropic's setup template that defines the IAM role names this storage was found to use at activation. Null if no version was recorded, for example when the storage isn't activated yet or isn't on S3.

  - `status: BetaPendingConfigurationExternalStorageStatus or BetaAvailableExternalStorageStatus or BetaActiveExternalStorageStatus or BetaDrainingExternalStorageStatus`

    - `BetaPendingConfigurationExternalStorageStatus object`

      The storage isn't verified yet.

      - `type: "pending_configuration"`

        default: pending_configuration

    - `BetaAvailableExternalStorageStatus object`

      The storage is verified, no Workspace has it attached, and Anthropic doesn't use
      the bucket.

      - `type: "available"`

        default: available

      - `healthy: boolean`

        Whether the bucket passed its latest recorded check. It can stay `true` after the bucket stops working, so don't use it for monitoring.

      - `last_checked_at: string`

        When the bucket's latest recorded check ran, in RFC 3339 format.

        format: date-time

    - `BetaActiveExternalStorageStatus object`

      At least one Workspace has the storage attached.

      - `type: "active"`

        default: active

      - `healthy: boolean`

        Whether the bucket passed its latest recorded check. It can stay `true` after the bucket stops working, so don't use it for monitoring.

      - `last_checked_at: string`

        When the bucket's latest recorded check ran, in RFC 3339 format.

        format: date-time

    - `BetaDrainingExternalStorageStatus object`

      No Workspace has the storage attached. A Workspace can attach it again, unless
      `removal_started` is true.

      - `type: "draining"`

        default: draining

      - `healthy: boolean`

        Whether the bucket passed its latest recorded check. It can stay `true` after the bucket stops working, so don't use it for monitoring.

      - `last_checked_at: string`

        When the bucket's latest recorded check ran, in RFC 3339 format.

        format: date-time

      - `removal_started: boolean`

        True once a delete has started removing this storage. The removal can't be undone: the storage can no longer be attached, and another delete finishes the removal.

        default: false

  - `updated_at: string`

    format: date-time

  - `user_profile_id: string or null`

    The user profile the storage is bound to, or null.

#### Errors

Any method can also return the general [HTTP errors](https://platform.claude.com/docs/en/api/errors?sdk=http).

Each code below is the value of `error.details.error_code` in the response body.

- `invalid_storage_arn` (HTTP status 400)

  On Claude Platform on AWS, the External Storage ID in the request is neither a bucket ARN nor an `estrg_` ID, or it is the `estrg_` ID of AWS storage. Name AWS storage by its bucket ARN, `arn:<partition>:s3:::<bucket_name>`, which responses return as its `id`.
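
The two conditions behind `invalid_storage_arn` can be sketched as a local check. The function name is hypothetical, and it looks only at the shape of the ID, so passing it does not mean the storage exists.

```bash
# Hypothetical check for Claude Platform on AWS.
# $1 is the External Storage ID, $2 is the storage's provider_config.type.
valid_platform_aws_id() {
  case "$1" in
    arn:*:s3:::?*) return 0 ;;          # bucket ARN
    estrg_?*) [ "$2" != "aws" ] ;;      # estrg_ ID, rejected for AWS storage
    *) return 1 ;;                      # neither form
  esac
}
```

For example, `valid_platform_aws_id estrg_01SDCCSbTxrXDpWc1phhtcfK aws` fails, while `valid_platform_aws_id arn:aws:s3:::acme-safety-retention aws` succeeds.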

#### Example

```bash
curl "https://api.anthropic.com/v1/organizations/external_storage/$EXTERNAL_STORAGE_ID" \
    -H 'anthropic-version: 2026-10-21' \
    -H 'anthropic-beta: efs-2026-10-01' \
    -H "Authorization: Bearer $ANTHROPIC_API_KEY"
```

##### Response (200)

```json
{
  "id": "estrg_01SDCCSbTxrXDpWc1phhtcfK",
  "created_at": "2024-10-30T23:58:27.427722Z",
  "display_name": "display_name",
  "provider_config": {
    "account_id": "111122223333",
    "bucket_name": "acme-safety-retention",
    "region": "us-east-1",
    "type": "aws"
  },
  "setup_template_version": "2",
  "status": {
    "type": "pending_configuration"
  },
  "type": "external_storage",
  "updated_at": "2024-10-30T23:58:27.427722Z",
  "user_profile_id": "uprof_01SDCCSbTxrXDpWc1phhtcfK"
}
```

#### Example (Claude Platform on AWS)

```bash
curl "https://aws-external-anthropic.$AWS_REGION.api.aws/v1/organizations/external_storage/$EXTERNAL_STORAGE_ID" \
    -H 'anthropic-version: 2026-10-21' \
    -H 'anthropic-beta: efs-2026-10-01' \
    --aws-sigv4 "aws:amz:$AWS_REGION:aws-external-anthropic" \
    --user "$AWS_ACCESS_KEY_ID:$AWS_SECRET_ACCESS_KEY" \
    -H "x-amz-security-token: $AWS_SESSION_TOKEN" \
    -H "anthropic-workspace-id: $ANTHROPIC_AWS_WORKSPACE_ID"
```

### Update External Storage

**POST** `/v1/organizations/external_storage/{external_storage_id}`

Rename External Storage or clear its name, in any status.

#### Path parameters

- `external_storage_id: string`

  The External Storage ID, which starts with `estrg_`. Through Claude Platform on AWS, storage whose `provider_config.type` is `aws` has its bucket ARN as its ID instead: `arn:<partition>:s3:::<bucket_name>`, where `<partition>` is the partition of the bucket's region.

#### Headers

- `"anthropic-version": optional string`

  The version of the Claude API you want to use.

  Read more about versioning and our version history [here](https://platform.claude.com/docs/en/api/versioning?sdk=http).

- `"anthropic-beta": array of AnthropicBeta`

  This endpoint is in beta: requests must send `efs-2026-10-01` in this header.

  - `string`

  - `"computer-use-2024-10-22"`

  - `"computer-use-2025-01-24"`

  - `"output-128k-2025-02-19"`

  - `"mcp-client-2025-04-04"`

  - `"mcp-client-2025-11-20"`

  - `"dev-full-thinking-2025-05-14"`

  - `"interleaved-thinking-2025-05-14"`

  - `"code-execution-2025-05-22"`

  - `"context-1m-2025-08-07"`

  - `"context-management-2025-06-27"`

  - `"model-context-window-exceeded-2025-08-26"`

  - `"fast-mode-2026-02-01"`

  - `"output-300k-2026-03-24"`

  - `"user-profiles-2026-03-24"`

  - `"user-profiles-2026-08-18"`

  - `"user-profiles-2026-09-04"`

  - `"advisor-tool-2026-03-01"`

  - `"managed-agents-2026-04-01"`

  - `"dreaming-2026-04-21"`

  - `"thinking-token-count-2026-05-13"`

  - `"server-side-fallback-2026-06-01"`

  - `"server-side-fallback-2026-07-01"`

  - `"fallback-credit-2026-06-01"`

  - `"fallback-credit-2026-07-01"`

  - `"agent-memory-2026-07-22"`

  - `"mid-conversation-tool-changes-2026-07-01"`

  - `"compact-2026-01-12"`

  - `"computer-use-2025-11-24"`

  - `"mcp-tunnels-2026-06-22"`

  - `"structured-outputs-2025-11-13"`

  - `"task-budgets-2026-03-13"`

  - `"thinking-display-updates-2026-08-18"`

  - `"mid-conversation-output-config-2026-07-01"`

  - `"thinking-binding-controls-2026-08-01"`

  - `"mid-conversation-system-clear-at-2026-08-21"`

  - `"compact-2026-09-04"`

  - `"inline-tools-2026-09-15"`

  - `"mcp-client-2026-09-15"`

  - `"ce-plugins-2026-09-01"`

  - `"spend-limit-reads-2026-09-26"`

  - `"telemetry-destinations-2026-08-11"`

  - `"webhooks-2026-10-07"`

  - `"admin-user-sign-out-2026-10-08"`

  - `"message-threads-2026-08-12"`

  - `"analytics-usage-cost-2026-08-24"`

  - `"experimental-claude-tag-2026-10-21"`

  - `"admin-ip-allowlist-2026-10-22"`

  - `"ce-claude-code-managed-settings-2026-10-06"`

  - `"ce-connectors-2026-09-16"`

  - `"ce-project-tags-2026-10-09"`

  - `"efs-2026-10-01"`

  - `"google-managed-data-controls-2026-09-01"`

  - `"mcp-client-2026-11-21"`

  - `"platform-efs-attestation-2026-11-05"`

  - `"resumption-2026-10-08"`

  - `"thinking-display-titles-2026-12-01"`

  - `"user-profiles-billing-2026-10-01"`

#### Body parameters

- `display_name: string or null`

  Human-friendly display name; null clears it.

  minLength: 1, maxLength: 255
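
Renaming and clearing use the same request; only the value of `display_name` differs. A minimal sketch, with a hypothetical function name and assuming `jq` is installed to escape the name as JSON:

```bash
# Hypothetical helper: $1 is the External Storage ID, $2 is the new name.
# Omit $2 to clear the name.
update_storage_name() {
  if [ "$#" -ge 2 ]; then
    body=$(jq -cn --arg name "$2" '{display_name: $name}')  # jq handles JSON escaping
  else
    body='{"display_name": null}'
  fi
  curl "https://api.anthropic.com/v1/organizations/external_storage/$1" \
      -H 'Content-Type: application/json' \
      -H 'anthropic-version: 2026-10-21' \
      -H 'anthropic-beta: efs-2026-10-01' \
      -H "Authorization: Bearer $ANTHROPIC_API_KEY" \
      -d "$body"
}
```

To clear the name, send null rather than an empty string, which is shorter than the minimum length of 1.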

#### Returns

- `BetaExternalStorage object`

  A storage bucket in the organization's own cloud account. Anthropic writes
  inference data to it from each Workspace it is attached to.

  - `type: "external_storage"`

    default: external_storage

  - `id: string`

    The External Storage ID, which starts with `estrg_`. Through Claude Platform on AWS, storage whose `provider_config.type` is `aws` has its bucket ARN as its ID instead: `arn:<partition>:s3:::<bucket_name>`, where `<partition>` is the partition of the bucket's region.

  - `created_at: string`

    format: date-time

  - `display_name: string or null`

    Human-friendly display name. Null if none was set.

  - `provider_config: BetaAWSExternalStorageConfig or BetaGCPExternalStorageConfig`

    - `BetaAWSExternalStorageConfig object`

      An Amazon S3 bucket.

      - `type: "aws"`

        default: aws

      - `account_id: string`

        12-digit ID of the AWS account that owns the bucket.

      - `bucket_name: string`

        The bucket's name, without `s3://`.

      - `region: string`

        The bucket's AWS region.

    - `BetaGCPExternalStorageConfig object`

      A Google Cloud Storage bucket.

      - `type: "gcp"`

        default: gcp

      - `bucket_name: string`

        The bucket's name, without `gs://`.

      - `project_number: string`

        Number of the Google Cloud project that holds the bucket.

      - `region: string`

        The bucket's Google Cloud region.

  - `setup_template_version: string or null`

    The version of Anthropic's setup template that defines the IAM role names this storage was found to use at activation. Null if no version was recorded, for example when the storage isn't activated yet or isn't on S3.

  - `status: BetaPendingConfigurationExternalStorageStatus or BetaAvailableExternalStorageStatus or BetaActiveExternalStorageStatus or BetaDrainingExternalStorageStatus`

    - `BetaPendingConfigurationExternalStorageStatus object`

      The storage isn't verified yet.

      - `type: "pending_configuration"`

        default: pending_configuration

    - `BetaAvailableExternalStorageStatus object`

      The storage is verified, no Workspace has it attached, and Anthropic doesn't use
      the bucket.

      - `type: "available"`

        default: available

      - `healthy: boolean`

        Whether the bucket passed its latest recorded check. It can stay `true` after the bucket stops working, so don't use it for monitoring.

      - `last_checked_at: string`

        When the bucket's latest recorded check ran, in RFC 3339 format.

        format: date-time

    - `BetaActiveExternalStorageStatus object`

      At least one Workspace has the storage attached.

      - `type: "active"`

        default: active

      - `healthy: boolean`

        Whether the bucket passed its latest recorded check. It can stay `true` after the bucket stops working, so don't use it for monitoring.

      - `last_checked_at: string`

        When the bucket's latest recorded check ran, in RFC 3339 format.

        format: date-time

    - `BetaDrainingExternalStorageStatus object`

      No Workspace has the storage attached. A Workspace can attach it again, unless
      `removal_started` is true.

      - `type: "draining"`

        default: draining

      - `healthy: boolean`

        Whether the bucket passed its latest recorded check. It can stay `true` after the bucket stops working, so don't use it for monitoring.

      - `last_checked_at: string`

        When the bucket's latest recorded check ran, in RFC 3339 format.

        format: date-time

      - `removal_started: boolean`

        True once a delete has started removing this storage. The removal can't be undone, the storage can no longer be attached, and another delete finishes the removal.

        default: false

  - `updated_at: string`

    format: date-time

  - `user_profile_id: string or null`

    The user profile the storage is bound to, or null.
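
A client usually branches on `status.type` and, for `draining` storage, on `status.removal_started`. The following is a minimal sketch of that branching. The helper `describe_status` and the labels it prints are hypothetical, not part of the API.

```bash
# Hypothetical helper: summarize an External Storage status as one label.
# $1 = status.type, $2 = status.removal_started (only draining storage has it).
describe_status() {
  case "$1" in
    pending_configuration) echo "unverified" ;;
    available) echo "verified-unattached" ;;
    active) echo "attached" ;;
    draining)
      # Once a removal has started, the storage can't be attached again.
      if [ "${2:-false}" = "true" ]; then
        echo "removing"
      else
        echo "reattachable"
      fi
      ;;
    *) echo "unknown" ;;
  esac
}

describe_status draining true  # prints: removing
```

Assuming `jq` is installed and the response is saved in a file such as `storage.json`, the arguments can come from `describe_status $(jq -r '.status.type, (.status.removal_started // false)' storage.json)`. The sketch ignores `healthy` because that field can stay `true` after the bucket stops working.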

#### Errors

Any method can also return the general [HTTP errors](https://platform.claude.com/docs/en/api/errors?sdk=http).

Each code below is the value of `error.details.error_code` in the response body.

- `invalid_storage_arn` (HTTP status 400)

  On Claude Platform on AWS, the External Storage ID in the request is neither a bucket ARN nor an `estrg_` ID, or it is the `estrg_` ID of AWS storage. Name AWS storage by its bucket ARN, `arn:<partition>:s3:::<bucket_name>`, which responses return as its `id`.

- `sandbox_egress_restricted` (HTTP status 403)

  The request came from a Claude sandbox with restricted network access, and such sandboxes can't make this request. Send it from outside the sandbox, or from a sandbox with unrestricted network access.
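
A rough local check can catch the `invalid_storage_arn` cases before a request goes to Claude Platform on AWS. This is a sketch under the assumption that the ID's shape and the storage's `provider_config.type` are enough to predict the error. The helper `is_usable_platform_id` is hypothetical, and the server may validate more strictly.

```bash
# Hypothetical helper: succeed if the ID looks usable on Claude Platform on AWS.
# $1 = External Storage ID, $2 = provider_config.type ("aws" or "gcp").
# Assumption: shape checks only; the server remains the authority.
is_usable_platform_id() {
  case "$1" in
    arn:?*:s3:::?*) return 0 ;;      # bucket ARN
    estrg_?*) [ "$2" != "aws" ] ;;   # AWS storage must be named by its ARN
    *) return 1 ;;                   # neither an ARN nor an estrg_ ID
  esac
}

if ! is_usable_platform_id "estrg_01SDCCSbTxrXDpWc1phhtcfK" aws; then
  echo "use the bucket ARN instead"
fi
```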

#### Example

```bash
curl https://api.anthropic.com/v1/organizations/external_storage/$EXTERNAL_STORAGE_ID \
    -H 'Content-Type: application/json' \
    -H 'anthropic-version: 2026-10-21' \
    -H 'anthropic-beta: efs-2026-10-01' \
    -H "Authorization: Bearer $ANTHROPIC_API_KEY" \
    -d '{
          "display_name": "x"
        }'
```

##### Response (200)

```json
{
  "id": "estrg_01SDCCSbTxrXDpWc1phhtcfK",
  "created_at": "2024-10-30T23:58:27.427722Z",
  "display_name": "display_name",
  "provider_config": {
    "account_id": "111122223333",
    "bucket_name": "acme-safety-retention",
    "region": "us-east-1",
    "type": "aws"
  },
  "setup_template_version": "2",
  "status": {
    "type": "pending_configuration"
  },
  "type": "external_storage",
  "updated_at": "2024-10-30T23:58:27.427722Z",
  "user_profile_id": "uprof_01SDCCSbTxrXDpWc1phhtcfK"
}
```

#### Example (Claude Platform on AWS)

```bash
curl https://aws-external-anthropic.$AWS_REGION.api.aws/v1/organizations/external_storage/$EXTERNAL_STORAGE_ID \
    -H 'Content-Type: application/json' \
    -H 'anthropic-version: 2026-10-21' \
    -H 'anthropic-beta: efs-2026-10-01' \
    --aws-sigv4 "aws:amz:$AWS_REGION:aws-external-anthropic" \
    --user "$AWS_ACCESS_KEY_ID:$AWS_SECRET_ACCESS_KEY" \
    -H "x-amz-security-token: $AWS_SESSION_TOKEN" \
    -H "anthropic-workspace-id: $ANTHROPIC_AWS_WORKSPACE_ID" \
    -d '{
          "display_name": "x"
        }'
```

### Delete External Storage

**DELETE** `/v1/organizations/external_storage/{external_storage_id}`

Delete External Storage. Storage that is pending configuration, available, or active
but never attached is deleted immediately, unless an Enterprise Frontier Safeguards workspace
policy lists it. Deleting any other storage returns a 400 that says what to do next. On `draining`
storage, that 400 can mean this delete started a removal that can't be undone. To check,
get the storage: if `status.removal_started` is true, delete it again later to finish.
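
The delete-then-check flow can be sketched as follows. The helpers `next_delete_step` and `delete_storage` and the step names they print are hypothetical. The sketch assumes `jq` is installed and that a GET on the same path returns the storage.

```bash
# Hypothetical helper: choose the next step after a DELETE.
# $1 = HTTP status, $2 = error.details.error_code, $3 = status.removal_started
next_delete_step() {
  case "$1:$2" in
    200:*) echo "done" ;;
    400:external_storage_in_workspace_policy) echo "remove-from-policy" ;;
    400:external_storage_in_use)
      if [ "$3" = "true" ]; then
        echo "delete-again-later"   # removal started; a later delete finishes it
      else
        echo "follow-error-message"
      fi
      ;;
    *) echo "follow-error-message" ;;
  esac
}

# Hypothetical helper: send the DELETE and print the next step. $1 = storage ID.
delete_storage() {
  url="https://api.anthropic.com/v1/organizations/external_storage/$1"
  body=$(mktemp)
  http_status=$(curl -s -o "$body" -w '%{http_code}' -X DELETE "$url" \
    -H 'anthropic-version: 2026-10-21' \
    -H 'anthropic-beta: efs-2026-10-01' \
    -H "Authorization: Bearer $ANTHROPIC_API_KEY")
  error_code=$(jq -r '.error.details.error_code // ""' "$body")
  rm -f "$body"

  removal_started=false
  if [ "$error_code" = "external_storage_in_use" ]; then
    # Assumption: a GET on the same path returns the storage object.
    removal_started=$(curl -s "$url" \
      -H 'anthropic-version: 2026-10-21' \
      -H 'anthropic-beta: efs-2026-10-01' \
      -H "Authorization: Bearer $ANTHROPIC_API_KEY" |
      jq -r '.status.removal_started // false')
  fi
  next_delete_step "$http_status" "$error_code" "$removal_started"
}
```

Call it as `delete_storage "$EXTERNAL_STORAGE_ID"`. It reports the next step instead of looping, because a removal can't be undone and the caller should decide when to delete again.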

#### Path parameters

- `external_storage_id: string`

  The External Storage ID, which starts with `estrg_`. Through Claude Platform on AWS, storage whose `provider_config.type` is `aws` has its bucket ARN as its ID instead: `arn:<partition>:s3:::<bucket_name>`, where `<partition>` is the partition of the bucket's region.
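
As an illustration, the ARN form of the ID can be built from `provider_config.bucket_name` and `provider_config.region`. The helper `bucket_arn` is hypothetical. It assumes only the `aws`, `aws-cn`, and `aws-us-gov` partitions; AWS has others that this sketch doesn't cover.

```bash
# Hypothetical helper: print arn:<partition>:s3:::<bucket_name>.
# $1 = bucket name (without s3://), $2 = the bucket's AWS region.
bucket_arn() {
  # Assumption: only these three partitions are handled.
  case "$2" in
    cn-*) partition="aws-cn" ;;
    us-gov-*) partition="aws-us-gov" ;;
    *) partition="aws" ;;
  esac
  echo "arn:${partition}:s3:::$1"
}

bucket_arn acme-safety-retention us-east-1  # prints: arn:aws:s3:::acme-safety-retention
```

When a response for the storage is already at hand, copying its `id` is safer than rebuilding the ARN.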

#### Headers

- `"anthropic-version": optional string`

  The version of the Claude API you want to use.

  Read more about versioning and our version history [here](https://platform.claude.com/docs/en/api/versioning?sdk=http).

- `"anthropic-beta": array of AnthropicBeta`

  This endpoint is in beta: requests must send `efs-2026-10-01` in this header.

  - `string`

  - `"computer-use-2024-10-22"`

  - `"computer-use-2025-01-24"`

  - `"output-128k-2025-02-19"`

  - `"mcp-client-2025-04-04"`

  - `"mcp-client-2025-11-20"`

  - `"dev-full-thinking-2025-05-14"`

  - `"interleaved-thinking-2025-05-14"`

  - `"code-execution-2025-05-22"`

  - `"context-1m-2025-08-07"`

  - `"context-management-2025-06-27"`

  - `"model-context-window-exceeded-2025-08-26"`

  - `"fast-mode-2026-02-01"`

  - `"output-300k-2026-03-24"`

  - `"user-profiles-2026-03-24"`

  - `"user-profiles-2026-08-18"`

  - `"user-profiles-2026-09-04"`

  - `"advisor-tool-2026-03-01"`

  - `"managed-agents-2026-04-01"`

  - `"dreaming-2026-04-21"`

  - `"thinking-token-count-2026-05-13"`

  - `"server-side-fallback-2026-06-01"`

  - `"server-side-fallback-2026-07-01"`

  - `"fallback-credit-2026-06-01"`

  - `"fallback-credit-2026-07-01"`

  - `"agent-memory-2026-07-22"`

  - `"mid-conversation-tool-changes-2026-07-01"`

  - `"compact-2026-01-12"`

  - `"computer-use-2025-11-24"`

  - `"mcp-tunnels-2026-06-22"`

  - `"structured-outputs-2025-11-13"`

  - `"task-budgets-2026-03-13"`

  - `"thinking-display-updates-2026-08-18"`

  - `"mid-conversation-output-config-2026-07-01"`

  - `"thinking-binding-controls-2026-08-01"`

  - `"mid-conversation-system-clear-at-2026-08-21"`

  - `"compact-2026-09-04"`

  - `"inline-tools-2026-09-15"`

  - `"mcp-client-2026-09-15"`

  - `"ce-plugins-2026-09-01"`

  - `"spend-limit-reads-2026-09-26"`

  - `"telemetry-destinations-2026-08-11"`

  - `"webhooks-2026-10-07"`

  - `"admin-user-sign-out-2026-10-08"`

  - `"message-threads-2026-08-12"`

  - `"analytics-usage-cost-2026-08-24"`

  - `"experimental-claude-tag-2026-10-21"`

  - `"admin-ip-allowlist-2026-10-22"`

  - `"ce-claude-code-managed-settings-2026-10-06"`

  - `"ce-connectors-2026-09-16"`

  - `"ce-project-tags-2026-10-09"`

  - `"efs-2026-10-01"`

  - `"google-managed-data-controls-2026-09-01"`

  - `"mcp-client-2026-11-21"`

  - `"platform-efs-attestation-2026-11-05"`

  - `"resumption-2026-10-08"`

  - `"thinking-display-titles-2026-12-01"`

  - `"user-profiles-billing-2026-10-01"`

#### Returns

- `BetaDeletedExternalStorage object`

  - `type: "external_storage_deleted"`

    default: external_storage_deleted

  - `external_storage_id: string`

    The External Storage ID, which starts with `estrg_`. Through Claude Platform on AWS, storage whose `provider_config.type` is `aws` has its bucket ARN as its ID instead: `arn:<partition>:s3:::<bucket_name>`, where `<partition>` is the partition of the bucket's region.

  - `id: string`

    **Deprecated**: Use `external_storage_id` instead; `id` always has the same value.

    The External Storage ID, which starts with `estrg_`. Through Claude Platform on AWS, storage whose `provider_config.type` is `aws` has its bucket ARN as its ID instead: `arn:<partition>:s3:::<bucket_name>`, where `<partition>` is the partition of the bucket's region.

#### Errors

Any method can also return the general [HTTP errors](https://platform.claude.com/docs/en/api/errors?sdk=http).

Each code below is the value of `error.details.error_code` in the response body.

- `external_storage_in_use` (HTTP status 400)

  The External Storage is `active` or `draining`, so this delete didn't erase it. The error's `message` says what to do next. On `draining` storage, this delete may have started a removal that can't be undone: get the storage and read `status.removal_started`.

- `external_storage_in_workspace_policy` (HTTP status 400)

  The External Storage can't be deleted while an Enterprise Frontier Safeguards workspace policy lists it as allowed storage.

- `invalid_storage_arn` (HTTP status 400)

  On Claude Platform on AWS, the External Storage ID in the request is neither a bucket ARN nor an `estrg_` ID, or it is the `estrg_` ID of AWS storage. Name AWS storage by its bucket ARN, `arn:<partition>:s3:::<bucket_name>`, which responses return as its `id`.

- `sandbox_egress_restricted` (HTTP status 403)

  The request came from a Claude sandbox with restricted network access, and such sandboxes can't make this request. Send it from outside the sandbox, or from a sandbox with unrestricted network access.

#### Example

```bash
curl https://api.anthropic.com/v1/organizations/external_storage/$EXTERNAL_STORAGE_ID \
    -X DELETE \
    -H 'anthropic-version: 2026-10-21' \
    -H 'anthropic-beta: efs-2026-10-01' \
    -H "Authorization: Bearer $ANTHROPIC_API_KEY"
```

##### Response (200)

```json
{
  "id": "estrg_01SDCCSbTxrXDpWc1phhtcfK",
  "external_storage_id": "estrg_01SDCCSbTxrXDpWc1phhtcfK",
  "type": "external_storage_deleted"
}
```

#### Example (Claude Platform on AWS)

```bash
curl https://aws-external-anthropic.$AWS_REGION.api.aws/v1/organizations/external_storage/$EXTERNAL_STORAGE_ID \
    -X DELETE \
    -H 'anthropic-version: 2026-10-21' \
    -H 'anthropic-beta: efs-2026-10-01' \
    --aws-sigv4 "aws:amz:$AWS_REGION:aws-external-anthropic" \
    --user "$AWS_ACCESS_KEY_ID:$AWS_SECRET_ACCESS_KEY" \
    -H "x-amz-security-token: $AWS_SESSION_TOKEN" \
    -H "anthropic-workspace-id: $ANTHROPIC_AWS_WORKSPACE_ID"
```

### Activate External Storage

**POST** `/v1/organizations/external_storage/{external_storage_id}/activate`

Verify pending External Storage and make it available. Storage that is
already available, active, or draining is returned unchanged and is not
checked again.

#### Path parameters

- `external_storage_id: string`

  The External Storage ID, which starts with `estrg_`. Through Claude Platform on AWS, storage whose `provider_config.type` is `aws` has its bucket ARN as its ID instead: `arn:<partition>:s3:::<bucket_name>`, where `<partition>` is the partition of the bucket's region.

#### Headers

- `"anthropic-version": optional string`

  The version of the Claude API you want to use.

  Read more about versioning and our version history [here](https://platform.claude.com/docs/en/api/versioning?sdk=http).

- `"anthropic-beta": array of AnthropicBeta`

  This endpoint is in beta: requests must send `efs-2026-10-01` in this header.

  - `string`

  - `"computer-use-2024-10-22"`

  - `"computer-use-2025-01-24"`

  - `"output-128k-2025-02-19"`

  - `"mcp-client-2025-04-04"`

  - `"mcp-client-2025-11-20"`

  - `"dev-full-thinking-2025-05-14"`

  - `"interleaved-thinking-2025-05-14"`

  - `"code-execution-2025-05-22"`

  - `"context-1m-2025-08-07"`

  - `"context-management-2025-06-27"`

  - `"model-context-window-exceeded-2025-08-26"`

  - `"fast-mode-2026-02-01"`

  - `"output-300k-2026-03-24"`

  - `"user-profiles-2026-03-24"`

  - `"user-profiles-2026-08-18"`

  - `"user-profiles-2026-09-04"`

  - `"advisor-tool-2026-03-01"`

  - `"managed-agents-2026-04-01"`

  - `"dreaming-2026-04-21"`

  - `"thinking-token-count-2026-05-13"`

  - `"server-side-fallback-2026-06-01"`

  - `"server-side-fallback-2026-07-01"`

  - `"fallback-credit-2026-06-01"`

  - `"fallback-credit-2026-07-01"`

  - `"agent-memory-2026-07-22"`

  - `"mid-conversation-tool-changes-2026-07-01"`

  - `"compact-2026-01-12"`

  - `"computer-use-2025-11-24"`

  - `"mcp-tunnels-2026-06-22"`

  - `"structured-outputs-2025-11-13"`

  - `"task-budgets-2026-03-13"`

  - `"thinking-display-updates-2026-08-18"`

  - `"mid-conversation-output-config-2026-07-01"`

  - `"thinking-binding-controls-2026-08-01"`

  - `"mid-conversation-system-clear-at-2026-08-21"`

  - `"compact-2026-09-04"`

  - `"inline-tools-2026-09-15"`

  - `"mcp-client-2026-09-15"`

  - `"ce-plugins-2026-09-01"`

  - `"spend-limit-reads-2026-09-26"`

  - `"telemetry-destinations-2026-08-11"`

  - `"webhooks-2026-10-07"`

  - `"admin-user-sign-out-2026-10-08"`

  - `"message-threads-2026-08-12"`

  - `"analytics-usage-cost-2026-08-24"`

  - `"experimental-claude-tag-2026-10-21"`

  - `"admin-ip-allowlist-2026-10-22"`

  - `"ce-claude-code-managed-settings-2026-10-06"`

  - `"ce-connectors-2026-09-16"`

  - `"ce-project-tags-2026-10-09"`

  - `"efs-2026-10-01"`

  - `"google-managed-data-controls-2026-09-01"`

  - `"mcp-client-2026-11-21"`

  - `"platform-efs-attestation-2026-11-05"`

  - `"resumption-2026-10-08"`

  - `"thinking-display-titles-2026-12-01"`

  - `"user-profiles-billing-2026-10-01"`

#### Returns

- `BetaExternalStorage object`

  A storage bucket in the organization's own cloud account. Anthropic writes
  inference data to it from each Workspace it is attached to.

  - `type: "external_storage"`

    default: external_storage

  - `id: string`

    The External Storage ID, which starts with `estrg_`. Through Claude Platform on AWS, storage whose `provider_config.type` is `aws` has its bucket ARN as its ID instead: `arn:<partition>:s3:::<bucket_name>`, where `<partition>` is the partition of the bucket's region.

  - `created_at: string`

    format: date-time

  - `display_name: string or null`

    Human-friendly display name. Null if none was set.

  - `provider_config: BetaAWSExternalStorageConfig or BetaGCPExternalStorageConfig`

    - `BetaAWSExternalStorageConfig object`

      An Amazon S3 bucket.

      - `type: "aws"`

        default: aws

      - `account_id: string`

        12-digit ID of the AWS account that owns the bucket.

      - `bucket_name: string`

        The bucket's name, without `s3://`.

      - `region: string`

        The bucket's AWS region.

    - `BetaGCPExternalStorageConfig object`

      A Google Cloud Storage bucket.

      - `type: "gcp"`

        default: gcp

      - `bucket_name: string`

        The bucket's name, without `gs://`.

      - `project_number: string`

        Number of the Google Cloud project that holds the bucket.

      - `region: string`

        The bucket's Google Cloud region.

  - `setup_template_version: string or null`

    The version of Anthropic's setup template that matched this storage's IAM role names at activation. Null if no version was recorded, such as for storage that is not yet activated or is not on S3.

  - `status: BetaPendingConfigurationExternalStorageStatus or BetaAvailableExternalStorageStatus or BetaActiveExternalStorageStatus or BetaDrainingExternalStorageStatus`

    - `BetaPendingConfigurationExternalStorageStatus object`

      The storage isn't verified yet.

      - `type: "pending_configuration"`

        default: pending_configuration

    - `BetaAvailableExternalStorageStatus object`

      The storage is verified, no Workspace has it attached, and Anthropic doesn't use
      the bucket.

      - `type: "available"`

        default: available

      - `healthy: boolean`

        Whether the bucket passed its latest recorded check. It can stay `true` after the bucket stops working, so don't use it for monitoring.

      - `last_checked_at: string`

        When the bucket's latest recorded check ran, in RFC 3339 format.

        format: date-time

    - `BetaActiveExternalStorageStatus object`

      At least one Workspace has the storage attached.

      - `type: "active"`

        default: active

      - `healthy: boolean`

        Whether the bucket passed its latest recorded check. It can stay `true` after the bucket stops working, so don't use it for monitoring.

      - `last_checked_at: string`

        When the bucket's latest recorded check ran, in RFC 3339 format.

        format: date-time

    - `BetaDrainingExternalStorageStatus object`

      No Workspace has the storage attached. A Workspace can attach it again, unless
      `removal_started` is true.

      - `type: "draining"`

        default: draining

      - `healthy: boolean`

        Whether the bucket passed its latest recorded check. It can stay `true` after the bucket stops working, so don't use it for monitoring.

      - `last_checked_at: string`

        When the bucket's latest recorded check ran, in RFC 3339 format.

        format: date-time

      - `removal_started: boolean`

        True once a delete has started removing this storage. The removal can't be undone, the storage can no longer be attached, and another delete finishes the removal.

        default: false

  - `updated_at: string`

    format: date-time

  - `user_profile_id: string or null`

    The user profile the storage is bound to, or null.

#### Errors

Any method can also return the general [HTTP errors](https://platform.claude.com/docs/en/api/errors?sdk=http).

Each code below is the value of `error.details.error_code` in the response body.

- `grant_required` (HTTP status 400)

  Anthropic has not approved External Storage for the organization, for the Workspace, or (when the storage is bound to a user profile) for that user profile. Contact your Anthropic account team.

- `invalid_storage_arn` (HTTP status 400)

  On Claude Platform on AWS, the External Storage ID in the request is neither a bucket ARN nor an `estrg_` ID, or it is the `estrg_` ID of AWS storage. Name AWS storage by its bucket ARN, `arn:<partition>:s3:::<bucket_name>`, which responses return as its `id`.

- `organization_not_eligible` (HTTP status 400)

  The feature isn't offered to this organization. The error's `message` names the kind of organization or, when it names none, says to contact your Anthropic account team.

- `provider_not_allowed` (HTTP status 400)

  The request can't use External Storage on this cloud provider. The error's `message` says why.

- `storage_verification_failed` (HTTP status 400)

  The External Storage failed verification, so the request changed nothing. `failed_checks` lists what to fix.

- `user_profile_not_found` (HTTP status 400)

  The request depends on a user profile that does not exist in the organization or is no longer active. The request either names this user profile by ID, or names a resource, such as an External Key, that is bound to it.

- `sandbox_egress_restricted` (HTTP status 403)

  The request came from a Claude sandbox with restricted network access, and such sandboxes can't make this request. Send it from outside the sandbox, or from a sandbox with unrestricted network access.

- `authorization_check_unavailable` (HTTP status 503)

  One of the organization's approvals from Anthropic was temporarily unreadable, so nothing was done. Retry the request, waiting for the `Retry-After` delay first if the response gives one.
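
One way to handle `authorization_check_unavailable` is sketched here: retry on a 503 and honor `Retry-After` when it is present. The helpers `retry_delay` and `activate_with_retry`, the three-attempt limit, and the 5-second fallback are assumptions. The sketch treats every 503 as retryable and reads only the seconds form of `Retry-After`.

```bash
# Hypothetical helper: print Retry-After in seconds, or a fallback.
# $1 = file of response headers, $2 = fallback seconds.
retry_delay() {
  delay=$(tr -d '\r' < "$1" | awk 'tolower($1) == "retry-after:" { d = $2 } END { print d }')
  case "$delay" in
    ''|*[!0-9]*) echo "$2" ;;   # header missing or not a plain number of seconds
    *) echo "$delay" ;;
  esac
}

# Hypothetical helper: activate storage, retrying on 503. $1 = storage ID.
activate_with_retry() {
  headers=$(mktemp)
  body=$(mktemp)
  for attempt in 1 2 3; do   # assumption: at most three attempts
    http_status=$(curl -s -D "$headers" -o "$body" -w '%{http_code}' -X POST \
      "https://api.anthropic.com/v1/organizations/external_storage/$1/activate" \
      -H 'Content-Length: 0' \
      -H 'anthropic-version: 2026-10-21' \
      -H 'anthropic-beta: efs-2026-10-01' \
      -H "Authorization: Bearer $ANTHROPIC_API_KEY")
    if [ "$http_status" != "503" ] || [ "$attempt" -eq 3 ]; then
      break
    fi
    sleep "$(retry_delay "$headers" 5)"   # assumption: 5-second fallback
  done
  cat "$body"
  rm -f "$headers" "$body"
  [ "$http_status" = "200" ]   # exit status reflects the final attempt
}
```

Call it as `activate_with_retry "$EXTERNAL_STORAGE_ID"`. The 400 and 403 errors are not retried, since they need a change to the request, the bucket, or the organization's approvals.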

#### Example

```bash
curl https://api.anthropic.com/v1/organizations/external_storage/$EXTERNAL_STORAGE_ID/activate \
    -X POST \
    -H 'Content-Length: 0' \
    -H 'anthropic-version: 2026-10-21' \
    -H 'anthropic-beta: efs-2026-10-01' \
    -H "Authorization: Bearer $ANTHROPIC_API_KEY"
```

##### Response (200)

```json
{
  "id": "estrg_01SDCCSbTxrXDpWc1phhtcfK",
  "created_at": "2024-10-30T23:58:27.427722Z",
  "display_name": "display_name",
  "provider_config": {
    "account_id": "111122223333",
    "bucket_name": "acme-safety-retention",
    "region": "us-east-1",
    "type": "aws"
  },
  "setup_template_version": "2",
  "status": {
    "type": "pending_configuration"
  },
  "type": "external_storage",
  "updated_at": "2024-10-30T23:58:27.427722Z",
  "user_profile_id": "uprof_01SDCCSbTxrXDpWc1phhtcfK"
}
```

#### Example (Claude Platform on AWS)

```bash
curl https://aws-external-anthropic.$AWS_REGION.api.aws/v1/organizations/external_storage/$EXTERNAL_STORAGE_ID/activate \
    -X POST \
    -H 'anthropic-version: 2026-10-21' \
    -H 'anthropic-beta: efs-2026-10-01' \
    --aws-sigv4 "aws:amz:$AWS_REGION:aws-external-anthropic" \
    --user "$AWS_ACCESS_KEY_ID:$AWS_SECRET_ACCESS_KEY" \
    -H "x-amz-security-token: $AWS_SESSION_TOKEN" \
    -H "anthropic-workspace-id: $ANTHROPIC_AWS_WORKSPACE_ID"
```

## Organization › Providers › Google › Projects › Data Controls

### Get Google-Managed Project Data Controls

**GET** `/v1/organizations/providers/google/projects/{project_number}/data_controls`

Get a Google Cloud project's encryption keys and storage buckets for Claude on Google Cloud's Agent Platform, with each region's status.

Your organization must have proved that it owns the project.
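
The response keys its maps by region code rather than by Google location. A minimal sketch of the mapping described for `BetaGoogleManagedProjectDataControls` follows. The helper `region_code` is hypothetical, and it assumes the multi-region and global endpoints are passed in as `us`, `eu`, and `global`.

```bash
# Hypothetical helper: map a Google endpoint location to a region code.
# Assumption: multi-region and global endpoints are passed as us, eu, global.
region_code() {
  case "$1" in
    us|us-*) echo "us" ;;
    eu|europe-*) echo "eu" ;;
    asia-southeast1) echo "sg" ;;
    global) echo "global" ;;
    *) echo "unknown" ;;   # Anthropic may add regions
  esac
}

region_code europe-west1  # prints: eu
```

The `unknown` fallback avoids guessing a region for a location that the mapping doesn't list.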

#### Path parameters

- `project_number: string`

  The Google Cloud project's number, such as `123456789012`, not its project ID.
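
If only the project ID is known, the number can be looked up first. This sketch assumes the `gcloud` CLI is installed and authenticated with access to the project. The helper `resolve_project_number` is hypothetical.

```bash
# Hypothetical helper: print the project number for a project number or ID.
# Assumption: gcloud is installed and can describe the project.
resolve_project_number() {
  case "$1" in
    '') return 1 ;;
    *[!0-9]*)
      # Contains a non-digit, so treat it as a project ID and look up the number.
      gcloud projects describe "$1" --format='value(projectNumber)'
      ;;
    *) echo "$1" ;;   # all digits: already a project number
  esac
}

resolve_project_number 123456789012  # prints: 123456789012
```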

#### Headers

- `"anthropic-version": optional string`

  The version of the Claude API you want to use.

  Read more about versioning and our version history [here](https://platform.claude.com/docs/en/api/versioning?sdk=http).

- `"anthropic-beta": array of AnthropicBeta`

  This endpoint is in beta: requests must send `google-managed-data-controls-2026-09-01` in this header.

  - `string`

  - `"computer-use-2024-10-22"`

  - `"computer-use-2025-01-24"`

  - `"output-128k-2025-02-19"`

  - `"mcp-client-2025-04-04"`

  - `"mcp-client-2025-11-20"`

  - `"dev-full-thinking-2025-05-14"`

  - `"interleaved-thinking-2025-05-14"`

  - `"code-execution-2025-05-22"`

  - `"context-1m-2025-08-07"`

  - `"context-management-2025-06-27"`

  - `"model-context-window-exceeded-2025-08-26"`

  - `"fast-mode-2026-02-01"`

  - `"output-300k-2026-03-24"`

  - `"user-profiles-2026-03-24"`

  - `"user-profiles-2026-08-18"`

  - `"user-profiles-2026-09-04"`

  - `"advisor-tool-2026-03-01"`

  - `"managed-agents-2026-04-01"`

  - `"dreaming-2026-04-21"`

  - `"thinking-token-count-2026-05-13"`

  - `"server-side-fallback-2026-06-01"`

  - `"server-side-fallback-2026-07-01"`

  - `"fallback-credit-2026-06-01"`

  - `"fallback-credit-2026-07-01"`

  - `"agent-memory-2026-07-22"`

  - `"mid-conversation-tool-changes-2026-07-01"`

  - `"compact-2026-01-12"`

  - `"computer-use-2025-11-24"`

  - `"mcp-tunnels-2026-06-22"`

  - `"structured-outputs-2025-11-13"`

  - `"task-budgets-2026-03-13"`

  - `"thinking-display-updates-2026-08-18"`

  - `"mid-conversation-output-config-2026-07-01"`

  - `"thinking-binding-controls-2026-08-01"`

  - `"mid-conversation-system-clear-at-2026-08-21"`

  - `"compact-2026-09-04"`

  - `"inline-tools-2026-09-15"`

  - `"mcp-client-2026-09-15"`

  - `"ce-plugins-2026-09-01"`

  - `"spend-limit-reads-2026-09-26"`

  - `"telemetry-destinations-2026-08-11"`

  - `"webhooks-2026-10-07"`

  - `"admin-user-sign-out-2026-10-08"`

  - `"message-threads-2026-08-12"`

  - `"analytics-usage-cost-2026-08-24"`

  - `"experimental-claude-tag-2026-10-21"`

  - `"admin-ip-allowlist-2026-10-22"`

  - `"ce-claude-code-managed-settings-2026-10-06"`

  - `"ce-connectors-2026-09-16"`

  - `"ce-project-tags-2026-10-09"`

  - `"efs-2026-10-01"`

  - `"google-managed-data-controls-2026-09-01"`

  - `"mcp-client-2026-11-21"`

  - `"platform-efs-attestation-2026-11-05"`

  - `"resumption-2026-10-08"`

  - `"thinking-display-titles-2026-12-01"`

  - `"user-profiles-billing-2026-10-01"`

#### Returns

- `BetaGoogleManagedProjectDataControls object`

  A Google Cloud project's encryption key and storage bucket settings for Claude on Google Cloud's Agent Platform. Your organization has one of these objects for each Google Cloud project that it has proved it owns. You can read and update it, but not create or delete it.

  Keys and buckets are set for each region. A request's region depends on the Google endpoint it is sent to:

  - `us` is the US multi-region endpoint and the regional endpoint of every location whose name starts with `us-`.
  - `eu` is the EU multi-region endpoint and the regional endpoint of every location whose name starts with `europe-`.
  - `sg` is the `asia-southeast1` regional endpoint.
  - `global` is the global endpoint, wherever Google serves the request.

  Anthropic may add regions.

  - `type: "google_managed_project_data_controls"`

    Object type. Always `google_managed_project_data_controls`.

    default: google_managed_project_data_controls

  - `cmek: BetaGoogleManagedProjectCMEKControl`

    The customer-managed encryption key control: the key in your Google Cloud KMS that is set for each region. It covers the project's requests that name no user profile, and those that name a user profile with no key of its own for the project.

    - `BetaGoogleManagedProjectCMEKDisabled object`

      The control is off and has no keys.

      - `type: "disabled"`

        default: disabled

      - `retired_keys: array of BetaGoogleManagedProjectRetiredKey`

        Keys that a region has retired, earliest `expires_at` first.

        - `expires_at: string`

          When this entry is removed, in RFC 3339 format.

          format: date-time

        - `external_key_id: string`

          The ID of the retired External Key (`ekey_...`).

        - `region: string`

          The code of the region that retired the key.

    - `BetaGoogleManagedProjectCMEKEnabled object`

      The control is on and has a key for at least one region.

      - `type: "enabled"`

        default: enabled

      - `external_key_ids: map[string]`

        The ID of the External Key configured for each region (`ekey_...`), keyed by region code. A region with no key is left out.

      - `retired_keys: array of BetaGoogleManagedProjectRetiredKey`

        Keys that a region has retired, earliest `expires_at` first.

        - `expires_at: string`

          When this entry is removed, in RFC 3339 format.

          format: date-time

        - `external_key_id: string`

          The ID of the retired External Key (`ekey_...`).

        - `region: string`

          The code of the region that retired the key.

      - `status: map[BetaGoogleManagedProjectCMEKRegionStatus]`

        Each region's status for the control, keyed by region code. A region that isn't offered to your organization may have no entry, and Anthropic may add regions.

        - `BetaGoogleManagedProjectCMEKRegionNotConfigured object`

          No key is set for this region.

          - `type: "not_configured"`

            default: not_configured

          - `effective_external_key_id: string or null`

            The ID of the External Key that the region applies now (`ekey_...`). While a replacement key is `pending` or `failed`, this is the previous key. `null` when the region applies no key.

        - `BetaGoogleManagedProjectCMEKRegionPending object`

          The region is validating the configured key, or the key has passed validation and the region has not started to apply it.

          - `type: "pending"`

            default: pending

          - `effective_external_key_id: string or null`

            The ID of the External Key that the region applies now (`ekey_...`). While a replacement key is `pending` or `failed`, this is the previous key. `null` when the region applies no key.

          - `error: string or null`

            Why the latest validation attempt failed. `null` when no attempt has failed.

        - `BetaGoogleManagedProjectCMEKRegionActive object`

          The configured key passed validation, and the region applies it.

          - `type: "active"`

            default: active

          - `effective_external_key_id: string or null`

            The ID of the External Key that the region applies now (`ekey_...`). While a replacement key is `pending` or `failed`, this is the previous key. `null` when the region applies no key.

          - `error: string or null`

            Why Google Cloud KMS refused the region's latest use of the key. `null` when the region has no refusal to report. A `null` does not mean that the key works.

          - `last_checked_at: string or null`

            When the region last got a successful answer from Google Cloud KMS for the key, in RFC 3339 format. `null` when it has none to report.

            format: date-time

          - `validated_at: string`

            When the status last became `active`, in RFC 3339 format.

            format: date-time

        - `BetaGoogleManagedProjectCMEKRegionFailed object`

          The region stopped retrying validation before the configured key passed. To restart validation, send the region a key again. It can be the same key.

          - `type: "failed"`

            default: failed

          - `effective_external_key_id: string or null`

            The ID of the External Key that the region applies now (`ekey_...`). While a replacement key is `pending` or `failed`, this is the previous key. `null` when the region applies no key.

          - `error: string`

            Why the region cannot use the configured key.

        - `BetaGoogleManagedProjectCMEKRegionSuspended object`

          Anthropic has withdrawn or paused its approval of customer-managed keys for this project, so the region does not apply the control.

          - `type: "suspended"`

            default: suspended

          - `effective_external_key_id: string or null`

            The ID of the External Key that the region applies now (`ekey_...`). While a replacement key is `pending` or `failed`, this is the previous key. `null` when the region applies no key.

  - `project_number: string`

    The number of the Google Cloud project that these controls belong to, in decimal.

  - `storage: BetaGoogleManagedProjectStorageControl`

    The customer-owned storage control: the Cloud Storage bucket of yours that is set for each region. It covers the project's requests that name no user profile, and those that name a user profile with no bucket of its own for the project.

    - `BetaGoogleManagedProjectStorageDisabled object`

      The control is off and has no buckets.

      - `type: "disabled"`

        default: disabled

      - `retired_buckets: array of BetaGoogleManagedProjectRetiredBucket`

        Buckets that a region has retired, earliest `expires_at` first.

        - `bucket_name: string`

          The bucket's Cloud Storage name.

        - `expires_at: string`

          When this entry is removed, in RFC 3339 format.

          format: date-time

        - `project_number: string`

          The number of the Google Cloud project that holds the bucket, in decimal.

        - `region: string`

          The code of the region that retired the bucket.

    - `BetaGoogleManagedProjectStorageEnabled object`

      The control is on and has a bucket for at least one region.

      - `type: "enabled"`

        default: enabled

      - `buckets: map[BetaGoogleManagedProjectStorageBucket]`

        The bucket configured for each region, keyed by region code. A region with no bucket is left out.

        - `bucket_name: string`

          The bucket's Cloud Storage name.

        - `kms_key_name: string or null`

          The resource name of the Cloud KMS key that the bucket uses by default to encrypt objects. `null` until the region has confirmed the bucket, or when the bucket has no default key.

        - `location: string or null`

          The bucket's location, as Cloud Storage reports it. `null` until the region has confirmed the bucket.

        - `project_id: string or null`

          The ID of the project that holds the bucket. `null` until the region has confirmed the bucket.

        - `project_number: string`

          The number of the Google Cloud project that holds the bucket, in decimal.

      - `retired_buckets: array of BetaGoogleManagedProjectRetiredBucket`

        Buckets that a region has retired, earliest `expires_at` first.

        - `bucket_name: string`

          The bucket's Cloud Storage name.

        - `expires_at: string`

          When this entry is removed, in RFC 3339 format.

          format: date-time

        - `project_number: string`

          The number of the Google Cloud project that holds the bucket, in decimal.

        - `region: string`

          The code of the region that retired the bucket.

      - `status: map[BetaGoogleManagedProjectStorageRegionStatus]`

        Each region's status for the control, keyed by region code. A region that isn't offered to your organization may have no entry, and Anthropic may add regions.

        - `BetaGoogleManagedProjectStorageRegionNotConfigured object`

          No bucket is set for this region.

          - `type: "not_configured"`

            default: not_configured

          - `effective_bucket: BetaGoogleManagedProjectEffectiveBucket or null`

            The bucket that the region applies now. While a replacement bucket is `pending` or `failed`, this is the previous bucket. `null` when the region applies no bucket.

            - `bucket_name: string`

              The bucket's Cloud Storage name.

            - `project_number: string`

              The number of the Google Cloud project that holds the bucket, in decimal.

        - `BetaGoogleManagedProjectStorageRegionPending object`

          The region is verifying the configured bucket.

          - `type: "pending"`

            default: pending

          - `effective_bucket: BetaGoogleManagedProjectEffectiveBucket or null`

            The bucket that the region applies now. While a replacement bucket is `pending` or `failed`, this is the previous bucket. `null` when the region applies no bucket.

          - `failed_checks: array of BetaGoogleManagedProjectStorageFailedCheck`

            The checks that the latest reported verification attempt failed. Empty when none has failed.

            - `check: "bucket_settings" or "deletion_policy" or "encryption" or 8 more`

              Which check failed, such as `label_mismatch` or `grant_mismatch`. Anthropic may add values.

              - `"bucket_settings"`

              - `"deletion_policy"`

              - `"encryption"`

              - `"grant_mismatch"`

              - `"kms_key_refused"`

              - `"label_mismatch"`

              - `"lifecycle_rules"`

              - `"location_mismatch"`

              - `"probe_failed"`

              - `"project_not_verified"`

              - `"versioning"`

            - `message: string`

              What failed and, where you can fix it, what to change.

            - `role: "ingest" or "maintenance" or "media_erasure" or 2 more or null`

              For a check on one of the accounts that Anthropic uses to reach the bucket, the kind of access that account has, such as `ingest`. `null` for any other check. Anthropic may add values.

              - `"ingest"`

              - `"maintenance"`

              - `"media_erasure"`

              - `"read"`

              - `"verify"`

        - `BetaGoogleManagedProjectStorageRegionActive object`

          The configured bucket passed verification, and the region applies it.

          - `type: "active"`

            default: active

          - `effective_bucket: BetaGoogleManagedProjectEffectiveBucket or null`

            The bucket that the region applies now. While a replacement bucket is `pending` or `failed`, this is the previous bucket. `null` when the region applies no bucket.

          - `failed_checks: array of BetaGoogleManagedProjectStorageFailedCheck`

            The checks that the latest reported daily verification failed. Empty when it passed.

            - `check: "bucket_settings" or "deletion_policy" or "encryption" or 8 more`

              Which check failed, such as `label_mismatch` or `grant_mismatch`. Anthropic may add values.

            - `message: string`

              What failed and, where you can fix it, what to change.

            - `role: "ingest" or "maintenance" or "media_erasure" or 2 more or null`

              For a check on one of the accounts that Anthropic uses to reach the bucket, the kind of access that account has, such as `ingest`. `null` for any other check. Anthropic may add values.

          - `validated_at: string`

            When the status last became `active`, in RFC 3339 format.

            format: date-time

        - `BetaGoogleManagedProjectStorageRegionFailed object`

          The region stopped retrying verification before the configured bucket passed. To restart verification, send an update that sets a bucket for the region again. It can be the same bucket.

          - `type: "failed"`

            default: failed

          - `effective_bucket: BetaGoogleManagedProjectEffectiveBucket or null`

            The bucket that the region applies now. While a replacement bucket is `pending` or `failed`, this is the previous bucket. `null` when the region applies no bucket.

          - `failed_checks: array of BetaGoogleManagedProjectStorageFailedCheck`

            The checks that the last reported verification attempt failed.

            - `check: "bucket_settings" or "deletion_policy" or "encryption" or 8 more`

              Which check failed, such as `label_mismatch` or `grant_mismatch`. Anthropic may add values.

            - `message: string`

              What failed and, where you can fix it, what to change.

            - `role: "ingest" or "maintenance" or "media_erasure" or 2 more or null`

              For a check on one of the accounts that Anthropic uses to reach the bucket, the kind of access that account has, such as `ingest`. `null` for any other check. Anthropic may add values.

        - `BetaGoogleManagedProjectStorageRegionSuspended object`

          Anthropic has withdrawn or paused its approval of customer-owned storage for this project, so the region does not apply the control.

          - `type: "suspended"`

            default: suspended

          - `effective_bucket: BetaGoogleManagedProjectEffectiveBucket or null`

            The bucket that the region applies now. While a replacement bucket is `pending` or `failed`, this is the previous bucket. `null` when the region applies no bucket.

  - `updated_at: string`

    When an update last changed a control, or a region's status last changed, in RFC 3339 format. This value does not change when a region enters or leaves `suspended`, when only `last_checked_at` changes, or when a retired entry is removed.

    format: date-time
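
The fields in each `storage.status` entry depend on its `type`, so a client has to tolerate missing keys. A minimal sketch, assuming `jq` is installed, that prints each region's status, effective bucket, and failed checks (`summarize_storage` is a hypothetical helper, not part of the API):

```bash
# Hypothetical helper (assumes jq): reads a data controls object on stdin and
# prints "region status effective_bucket failed_checks", one line per region.
summarize_storage() {
  jq -r '
    (.storage.status // {})   # a disabled control has no status map
    | to_entries | sort_by(.key) | .[]
    | [ .key,
        .value.type,
        (.value.effective_bucket.bucket_name // "-"),
        # not_configured and suspended entries have no failed_checks field
        ((.value.failed_checks // []) | map(.check) | join(",")
          | if . == "" then "-" else . end)
      ]
    | join(" ")'
}
```

Pipe the response body into `summarize_storage`. Iterating over the map instead of hard-coding region codes keeps the output complete if Anthropic adds regions.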

#### Example

```bash
curl https://api.anthropic.com/v1/organizations/providers/google/projects/$PROJECT_NUMBER/data_controls \
    -H 'anthropic-version: 2026-10-21' \
    -H 'anthropic-beta: google-managed-data-controls-2026-09-01' \
    -H "Authorization: Bearer $ANTHROPIC_API_KEY"
```

##### Response (200)

```json
{
  "cmek": {
    "retired_keys": [
      {
        "expires_at": "2019-12-27T18:11:19.117Z",
        "external_key_id": "ekey_01SDCCSbTxrXDpWc1phhtcfK",
        "region": "us"
      }
    ],
    "type": "disabled"
  },
  "project_number": "123456789012",
  "storage": {
    "retired_buckets": [
      {
        "bucket_name": "bucket_name",
        "expires_at": "2019-12-27T18:11:19.117Z",
        "project_number": "project_number",
        "region": "us"
      }
    ],
    "type": "disabled"
  },
  "type": "google_managed_project_data_controls",
  "updated_at": "2019-12-27T18:11:19.117Z"
}
```

### Update Google-Managed Project Data Controls

**POST** `/v1/organizations/providers/google/projects/{project_number}/data_controls`

Turn a control on or off, or change the key or bucket set for a region. Controls and regions that you leave out stay as they are.

Your organization must have proved that it owns the project. Only one organization at a time can have controls turned on for a project.

**Requires a credential that identifies a user or a service account**: an OAuth access token with the `org:admin` scope, or an organization-scoped API key that belongs to a user or service account whose organization role can update these controls. The `admin`, `owner`, and `primary_owner` roles can update them. An Admin API key gets a `403` error.

#### Path parameters

- `project_number: string`

  The Google Cloud project's number, such as `123456789012`, not its project ID.

#### Headers

- `"anthropic-version": optional string`

  The version of the Claude API you want to use.

  Read more about versioning and our version history [here](https://platform.claude.com/docs/en/api/versioning?sdk=http).

- `"anthropic-beta": array of AnthropicBeta`

  This endpoint is in beta: requests must send `google-managed-data-controls-2026-09-01` in this header.

  - `string`

  - `"computer-use-2024-10-22"`

  - `"computer-use-2025-01-24"`

  - `"output-128k-2025-02-19"`

  - `"mcp-client-2025-04-04"`

  - `"mcp-client-2025-11-20"`

  - `"dev-full-thinking-2025-05-14"`

  - `"interleaved-thinking-2025-05-14"`

  - `"code-execution-2025-05-22"`

  - `"context-1m-2025-08-07"`

  - `"context-management-2025-06-27"`

  - `"model-context-window-exceeded-2025-08-26"`

  - `"fast-mode-2026-02-01"`

  - `"output-300k-2026-03-24"`

  - `"user-profiles-2026-03-24"`

  - `"user-profiles-2026-08-18"`

  - `"user-profiles-2026-09-04"`

  - `"advisor-tool-2026-03-01"`

  - `"managed-agents-2026-04-01"`

  - `"dreaming-2026-04-21"`

  - `"thinking-token-count-2026-05-13"`

  - `"server-side-fallback-2026-06-01"`

  - `"server-side-fallback-2026-07-01"`

  - `"fallback-credit-2026-06-01"`

  - `"fallback-credit-2026-07-01"`

  - `"agent-memory-2026-07-22"`

  - `"mid-conversation-tool-changes-2026-07-01"`

  - `"compact-2026-01-12"`

  - `"computer-use-2025-11-24"`

  - `"mcp-tunnels-2026-06-22"`

  - `"structured-outputs-2025-11-13"`

  - `"task-budgets-2026-03-13"`

  - `"thinking-display-updates-2026-08-18"`

  - `"mid-conversation-output-config-2026-07-01"`

  - `"thinking-binding-controls-2026-08-01"`

  - `"mid-conversation-system-clear-at-2026-08-21"`

  - `"compact-2026-09-04"`

  - `"inline-tools-2026-09-15"`

  - `"mcp-client-2026-09-15"`

  - `"ce-plugins-2026-09-01"`

  - `"spend-limit-reads-2026-09-26"`

  - `"telemetry-destinations-2026-08-11"`

  - `"webhooks-2026-10-07"`

  - `"admin-user-sign-out-2026-10-08"`

  - `"message-threads-2026-08-12"`

  - `"analytics-usage-cost-2026-08-24"`

  - `"experimental-claude-tag-2026-10-21"`

  - `"admin-ip-allowlist-2026-10-22"`

  - `"ce-claude-code-managed-settings-2026-10-06"`

  - `"ce-connectors-2026-09-16"`

  - `"ce-project-tags-2026-10-09"`

  - `"efs-2026-10-01"`

  - `"google-managed-data-controls-2026-09-01"`

  - `"mcp-client-2026-11-21"`

  - `"platform-efs-attestation-2026-11-05"`

  - `"resumption-2026-10-08"`

  - `"thinking-display-titles-2026-12-01"`

  - `"user-profiles-billing-2026-10-01"`

#### Body parameters

- `cmek: optional BetaGoogleManagedProjectCMEKControlParams`

  The customer-managed encryption key control. Leave it out to keep the control as it is. Send `cmek`, `storage`, or both.

  - `BetaGoogleManagedProjectCMEKDisabledParams object`

    Turns the control off and removes every region's key.

    - `type: "disabled"`

  - `BetaGoogleManagedProjectCMEKEnabledParams object`

    Turns the control on, or changes its keys while it is on.

    - `type: "enabled"`

    - `external_key_ids: optional map[string]`

      The External Key to use in each region, keyed by region code, such as `us` or `eu`. An External Key ID (`ekey_...`) sets that region's key, `null` removes it, and a region you leave out keeps its key. While the control is on, at least one region must have a key.

- `storage: optional BetaGoogleManagedProjectStorageControlParams`

  The customer-owned storage control. Leave it out to keep the control as it is. Send `cmek`, `storage`, or both.

  - `BetaGoogleManagedProjectStorageDisabledParams object`

    Turns the control off and removes every region's bucket.

    - `type: "disabled"`

  - `BetaGoogleManagedProjectStorageEnabledParams object`

    Turns the control on, or changes its buckets while it is on.

    - `type: "enabled"`

    - `buckets: optional map[BetaGoogleManagedProjectBucketReference]`

      The bucket to use in each region, keyed by region code, such as `us` or `eu`. An object with `project_number` and `bucket_name` sets that region's bucket, `null` removes it, and a region you leave out keeps its bucket. A bucket can serve only one region. While the control is on, at least one region must have a bucket.

      - `bucket_name: string`

        The bucket's Cloud Storage name.

      - `project_number: string`

        The number of the Google Cloud project that holds the bucket, in decimal.
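
Each region in an update is set, removed, or left alone. A minimal sketch of one body that does all three; the `update_body` helper and its arguments are hypothetical, and it assumes the values need no JSON escaping:

```bash
# Hypothetical helper: prints an update request body.
# Arguments: External Key ID, bucket's project number, bucket name.
# Assumes the arguments contain no characters that need JSON escaping.
update_body() {
  # cmek: sets the "us" key and removes the "eu" key with null.
  # storage: sets the "us" bucket. Omitted regions keep their current value.
  cat <<EOF
{
  "cmek": {
    "type": "enabled",
    "external_key_ids": {"us": "$1", "eu": null}
  },
  "storage": {
    "type": "enabled",
    "buckets": {"us": {"project_number": "$2", "bucket_name": "$3"}}
  }
}
EOF
}
```

Pass the result to curl with `-d "$(update_body "$KEY_ID" "$BUCKET_PROJECT_NUMBER" "$BUCKET_NAME")"`, where the variable names are placeholders. Because `us` gets a key in the same request, removing the `eu` key still leaves at least one region with a key.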

#### Returns

- `BetaGoogleManagedProjectDataControls object`

  A Google Cloud project's encryption key and storage bucket settings for Claude on Google Cloud's Agent Platform. Your organization has one of these objects for each Google Cloud project that it has proved it owns. You can read and update it, but not create or delete it.

  Keys and buckets are set for each region. A request's region depends on the Google endpoint it is sent to:

  - `us` is the US multi-region endpoint and the regional endpoint of every location whose name starts with `us-`.

  - `eu` is the EU multi-region endpoint and the regional endpoint of every location whose name starts with `europe-`.

  - `sg` is the `asia-southeast1` regional endpoint.

  - `global` is the global endpoint, wherever Google serves the request.

  Anthropic may add regions.

  - `type: "google_managed_project_data_controls"`

    Object type. Always `google_managed_project_data_controls`.

    default: google_managed_project_data_controls

  - `cmek: BetaGoogleManagedProjectCMEKControl`

    The customer-managed encryption key control: the key in your Google Cloud KMS that is set for each region. It covers the project's requests that name no user profile, and those that name a user profile with no key of its own for the project.

    - `BetaGoogleManagedProjectCMEKDisabled object`

      The control is off and has no keys.

      - `type: "disabled"`

        default: disabled

      - `retired_keys: array of BetaGoogleManagedProjectRetiredKey`

        Keys that a region has retired, earliest `expires_at` first.

        - `expires_at: string`

          When this entry is removed, in RFC 3339 format.

          format: date-time

        - `external_key_id: string`

          The ID of the retired External Key (`ekey_...`).

        - `region: string`

          The code of the region that retired the key.

    - `BetaGoogleManagedProjectCMEKEnabled object`

      The control is on and has a key for at least one region.

      - `type: "enabled"`

        default: enabled

      - `external_key_ids: map[string]`

        The ID of the External Key configured for each region (`ekey_...`), keyed by region code. A region with no key is left out.

      - `retired_keys: array of BetaGoogleManagedProjectRetiredKey`

        Keys that a region has retired, earliest `expires_at` first.

        - `expires_at: string`

          When this entry is removed, in RFC 3339 format.

          format: date-time

        - `external_key_id: string`

          The ID of the retired External Key (`ekey_...`).

        - `region: string`

          The code of the region that retired the key.

      - `status: map[BetaGoogleManagedProjectCMEKRegionStatus]`

        Each region's status for the control, keyed by region code. A region that is not offered to your organization may have no entry, and Anthropic may add regions.

        - `BetaGoogleManagedProjectCMEKRegionNotConfigured object`

          No key is set for this region.

          - `type: "not_configured"`

            default: not_configured

          - `effective_external_key_id: string or null`

            The ID of the External Key that the region applies now (`ekey_...`). While a replacement key is `pending` or `failed`, this is the previous key. `null` when the region applies no key.

        - `BetaGoogleManagedProjectCMEKRegionPending object`

          The region is validating the configured key, or the key has passed validation and the region has not started to apply it.

          - `type: "pending"`

            default: pending

          - `effective_external_key_id: string or null`

            The ID of the External Key that the region applies now (`ekey_...`). While a replacement key is `pending` or `failed`, this is the previous key. `null` when the region applies no key.

          - `error: string or null`

            Why the latest validation attempt failed. `null` when no attempt has failed.

        - `BetaGoogleManagedProjectCMEKRegionActive object`

          The configured key passed validation, and the region applies it.

          - `type: "active"`

            default: active

          - `effective_external_key_id: string or null`

            The ID of the External Key that the region applies now (`ekey_...`). While a replacement key is `pending` or `failed`, this is the previous key. `null` when the region applies no key.

          - `error: string or null`

            Why Google Cloud KMS refused the region's latest use of the key. `null` when the region has no refusal to report. A `null` does not mean that the key works.

          - `last_checked_at: string or null`

            When the region last got a successful answer from Google Cloud KMS for the key, in RFC 3339 format. `null` when it has none to report.

            format: date-time

          - `validated_at: string`

            When the status last became `active`, in RFC 3339 format.

            format: date-time

        - `BetaGoogleManagedProjectCMEKRegionFailed object`

          The region stopped retrying validation before the configured key passed. To restart validation, send an update that sets a key for the region again. It can be the same key.

          - `type: "failed"`

            default: failed

          - `effective_external_key_id: string or null`

            The ID of the External Key that the region applies now (`ekey_...`). While a replacement key is `pending` or `failed`, this is the previous key. `null` when the region applies no key.

          - `error: string`

            Why the region cannot use the configured key.

        - `BetaGoogleManagedProjectCMEKRegionSuspended object`

          Anthropic has withdrawn or paused its approval of customer-managed keys for this project, so the region does not apply the control.

          - `type: "suspended"`

            default: suspended

          - `effective_external_key_id: string or null`

            The ID of the External Key that the region applies now (`ekey_...`). While a replacement key is `pending` or `failed`, this is the previous key. `null` when the region applies no key.

  - `project_number: string`

    The number of the Google Cloud project that these controls belong to, in decimal.

  - `storage: BetaGoogleManagedProjectStorageControl`

    The customer-owned storage control: the bucket in your Cloud Storage that is set for each region. It covers the project's requests that name no user profile, and those that name a user profile with no bucket of its own for the project.

    - `BetaGoogleManagedProjectStorageDisabled object`

      The control is off and has no buckets.

      - `type: "disabled"`

        default: disabled

      - `retired_buckets: array of BetaGoogleManagedProjectRetiredBucket`

        Buckets that a region has retired, earliest `expires_at` first.

        - `bucket_name: string`

          The bucket's Cloud Storage name.

        - `expires_at: string`

          When this entry is removed, in RFC 3339 format.

          format: date-time

        - `project_number: string`

          The number of the Google Cloud project that holds the bucket, in decimal.

        - `region: string`

          The code of the region that retired the bucket.

    - `BetaGoogleManagedProjectStorageEnabled object`

      The control is on and has a bucket for at least one region.

      - `type: "enabled"`

        default: enabled

      - `buckets: map[BetaGoogleManagedProjectStorageBucket]`

        The bucket configured for each region, keyed by region code. A region with no bucket is left out.

        - `bucket_name: string`

          The bucket's Cloud Storage name.

        - `kms_key_name: string or null`

          The resource name of the Cloud KMS key that the bucket uses to encrypt objects by default. `null` until the region has confirmed the bucket, or when the bucket has no default key.

        - `location: string or null`

          The bucket's location, as Cloud Storage reports it. `null` until the region has confirmed the bucket.

        - `project_id: string or null`

          The ID of the project that holds the bucket. `null` until the region has confirmed the bucket.

        - `project_number: string`

          The number of the Google Cloud project that holds the bucket, in decimal.

      - `retired_buckets: array of BetaGoogleManagedProjectRetiredBucket`

        Buckets that a region has retired, earliest `expires_at` first.

        - `bucket_name: string`

          The bucket's Cloud Storage name.

        - `expires_at: string`

          When this entry is removed, in RFC 3339 format.

          format: date-time

        - `project_number: string`

          The number of the Google Cloud project that holds the bucket, in decimal.

        - `region: string`

          The code of the region that retired the bucket.

      - `status: map[BetaGoogleManagedProjectStorageRegionStatus]`

        Each region's status for the control, keyed by region code. A region that is not offered to your organization may have no entry, and Anthropic may add regions.

        - `BetaGoogleManagedProjectStorageRegionNotConfigured object`

          No bucket is set for this region.

          - `type: "not_configured"`

            default: not_configured

          - `effective_bucket: BetaGoogleManagedProjectEffectiveBucket or null`

            The bucket that the region applies now. While a replacement bucket is `pending` or `failed`, this is the previous bucket. `null` when the region applies no bucket.

            - `bucket_name: string`

              The bucket's Cloud Storage name.

            - `project_number: string`

              The number of the Google Cloud project that holds the bucket, in decimal.

        - `BetaGoogleManagedProjectStorageRegionPending object`

          The region is verifying the configured bucket.

          - `type: "pending"`

            default: pending

          - `effective_bucket: BetaGoogleManagedProjectEffectiveBucket or null`

            The bucket that the region applies now. While a replacement bucket is `pending` or `failed`, this is the previous bucket. `null` when the region applies no bucket.

          - `failed_checks: array of BetaGoogleManagedProjectStorageFailedCheck`

            The checks that the latest reported verification attempt failed. Empty when none has failed.

            - `check: "bucket_settings" or "deletion_policy" or "encryption" or 8 more`

              Which check failed, such as `label_mismatch` or `grant_mismatch`. Anthropic may add values.

              - `"bucket_settings"`

              - `"deletion_policy"`

              - `"encryption"`

              - `"grant_mismatch"`

              - `"kms_key_refused"`

              - `"label_mismatch"`

              - `"lifecycle_rules"`

              - `"location_mismatch"`

              - `"probe_failed"`

              - `"project_not_verified"`

              - `"versioning"`

            - `message: string`

              What failed and, where you can fix it, what to change.

            - `role: "ingest" or "maintenance" or "media_erasure" or 2 more or null`

              For a check on one of the accounts that Anthropic uses to reach the bucket, the kind of access that account has, such as `ingest`. `null` for any other check. Anthropic may add values.

              - `"ingest"`

              - `"maintenance"`

              - `"media_erasure"`

              - `"read"`

              - `"verify"`

        - `BetaGoogleManagedProjectStorageRegionActive object`

          The configured bucket passed verification, and the region applies it.

          - `type: "active"`

            default: active

          - `effective_bucket: BetaGoogleManagedProjectEffectiveBucket or null`

            The bucket that the region applies now. While a replacement bucket is `pending` or `failed`, this is the previous bucket. `null` when the region applies no bucket.

          - `failed_checks: array of BetaGoogleManagedProjectStorageFailedCheck`

            The checks that the latest reported daily verification failed. Empty when it passed.

            - `check: "bucket_settings" or "deletion_policy" or "encryption" or 8 more`

              Which check failed, such as `label_mismatch` or `grant_mismatch`. Anthropic may add values.

            - `message: string`

              What failed and, where you can fix it, what to change.

            - `role: "ingest" or "maintenance" or "media_erasure" or 2 more or null`

              For a check on one of the accounts that Anthropic uses to reach the bucket, the kind of access that account has, such as `ingest`. `null` for any other check. Anthropic may add values.

          - `validated_at: string`

            When the status last became `active`, in RFC 3339 format.

            format: date-time

        - `BetaGoogleManagedProjectStorageRegionFailed object`

          The region stopped retrying verification before the configured bucket passed. To restart verification, send an update that sets a bucket for the region again. It can be the same bucket.

          - `type: "failed"`

            default: failed

          - `effective_bucket: BetaGoogleManagedProjectEffectiveBucket or null`

            The bucket that the region applies now. While a replacement bucket is `pending` or `failed`, this is the previous bucket. `null` when the region applies no bucket.

          - `failed_checks: array of BetaGoogleManagedProjectStorageFailedCheck`

            The checks that the last reported verification attempt failed.

            - `check: "bucket_settings" or "deletion_policy" or "encryption" or 8 more`

              Which check failed, such as `label_mismatch` or `grant_mismatch`. Anthropic may add values.

            - `message: string`

              What failed and, where you can fix it, what to change.

            - `role: "ingest" or "maintenance" or "media_erasure" or 2 more or null`

              For a check on one of the accounts that Anthropic uses to reach the bucket, the kind of access that account has, such as `ingest`. `null` for any other check. Anthropic may add values.

        - `BetaGoogleManagedProjectStorageRegionSuspended object`

          Anthropic has withdrawn or paused its approval of customer-owned storage for this project, so the region does not apply the control.

          - `type: "suspended"`

            default: suspended

          - `effective_bucket: BetaGoogleManagedProjectEffectiveBucket or null`

            The bucket that the region applies now. While a replacement bucket is `pending` or `failed`, this is the previous bucket. `null` when the region applies no bucket.

  - `updated_at: string`

    When an update last changed a control, or a region's status last changed, in RFC 3339 format. This value does not change when a region enters or leaves `suspended`, when only `last_checked_at` changes, or when a retired entry is removed.

    format: date-time
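
The endpoint-to-region rules for `BetaGoogleManagedProjectDataControls` can be sketched as a lookup. The `control_region` helper is hypothetical, and it assumes the multi-region and global endpoints are passed in as `us`, `eu`, and `global`:

```bash
# Hypothetical helper: maps a Google location name to a control region code.
# Assumption: multi-region and global endpoints are named "us", "eu", "global".
control_region() {
  case "$1" in
    us | us-*)       echo us ;;
    eu | europe-*)   echo eu ;;
    asia-southeast1) echo sg ;;
    global)          echo global ;;
    *)               return 1 ;;  # no documented mapping; regions may be added
  esac
}
```

Returning a nonzero status for other locations makes an unmapped location visible instead of assigning it to the wrong key or bucket.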

#### Errors

Any method can also return the general [HTTP errors](https://platform.claude.com/docs/en/api/errors?sdk=http).

Each code below is the value of `error.details.error_code` in the response body.

- `cmek_not_approved` (HTTP status 400)

  Anthropic has not approved customer-managed encryption keys for the organization, project or user profile this request applies to, or has paused or withdrawn its approval. If you did not expect this, contact Anthropic.

- `external_key_not_found` (HTTP status 400)

  The organization has no active External Key with this ID. The message names the field.

- `external_key_provider_mismatch` (HTTP status 400)

  The External Key is held by a key management service that this endpoint does not accept. The message names the field and the service that the endpoint accepts.

- `gcp_project_not_verified` (HTTP status 400)

  The organization has not proved that it owns the Google Cloud project that holds the key or bucket. The message names the field.

- `key_profile_mismatch` (HTTP status 400)

  After this request, the External Key and the Workspace would not have the same user profile. A key and its Workspace must have the same user profile, or both have none.

- `organization_not_eligible` (HTTP status 400)

  The feature isn't offered to this organization. The error's `message` names the kind of organization or, when it names none, says to contact your Anthropic account team.

- `region_not_supported` (HTTP status 400)

  The request names a region code that the control does not accept from this organization. The message names the field.

- `storage_not_approved` (HTTP status 400)

  Anthropic has not approved keeping data in a customer-owned storage bucket for the organization, project or user profile this request applies to, or has paused or withdrawn its approval. If you did not expect this, contact Anthropic.

- `sandbox_egress_restricted` (HTTP status 403)

  The request came from a Claude sandbox with restricted network access, which is not allowed to make this request. Send it from outside the sandbox, or from a sandbox with unrestricted network access.

- `gcp_project_controlled_by_another_organization` (HTTP status 409)

  Another organization has data controls turned on for this Google Cloud project, or turned them off recently. The message says how long to wait.

- `storage_in_use` (HTTP status 409)

  The bucket is already in use, or was in use recently. Name a different bucket.

- `authorization_check_unavailable` (HTTP status 503)

  One of the organization's approvals from Anthropic was temporarily unreadable, so the request changed nothing. Retry the request, waiting for the `Retry-After` delay if the response gives one.
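
One way to act on these codes is to group them by next step. This is a sketch: the `next_step` helper and its output labels are hypothetical, and the grouping is one reading of the descriptions above.

```bash
# Hypothetical helper: maps error.details.error_code to an illustrative label.
next_step() {
  case "$1" in
    authorization_check_unavailable)
      echo retry ;;              # honor Retry-After when present
    gcp_project_controlled_by_another_organization)
      echo wait ;;               # the message says how long
    cmek_not_approved | storage_not_approved)
      echo contact_anthropic ;;  # approval is missing, paused, or withdrawn
    external_key_not_found | external_key_provider_mismatch | key_profile_mismatch)
      echo fix_request ;;        # a problem with the key that was sent
    gcp_project_not_verified | region_not_supported | storage_in_use)
      echo fix_request ;;        # a problem with the project, region, or bucket
    sandbox_egress_restricted)
      echo change_network ;;
    *)
      echo read_message ;;       # organization_not_eligible and unknown codes
  esac
}
```

With the error body saved to a placeholder file `error.json` and `jq` installed, call it as `next_step "$(jq -r '.error.details.error_code' error.json)"`.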

#### Example

```bash
curl https://api.anthropic.com/v1/organizations/providers/google/projects/$PROJECT_NUMBER/data_controls \
    -H 'Content-Type: application/json' \
    -H 'anthropic-version: 2026-10-21' \
    -H 'anthropic-beta: google-managed-data-controls-2026-09-01' \
    -H "Authorization: Bearer $ANTHROPIC_API_KEY" \
    -d '{}'
```

##### Response (200)

```json
{
  "cmek": {
    "retired_keys": [
      {
        "expires_at": "2019-12-27T18:11:19.117Z",
        "external_key_id": "ekey_01SDCCSbTxrXDpWc1phhtcfK",
        "region": "us"
      }
    ],
    "type": "disabled"
  },
  "project_number": "123456789012",
  "storage": {
    "retired_buckets": [
      {
        "bucket_name": "bucket_name",
        "expires_at": "2019-12-27T18:11:19.117Z",
        "project_number": "project_number",
        "region": "us"
      }
    ],
    "type": "disabled"
  },
  "type": "google_managed_project_data_controls",
  "updated_at": "2019-12-27T18:11:19.117Z"
}
```
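
After an update sets a key, the region can stay `pending` while it validates the key. A minimal polling sketch, assuming `jq` is installed; the `wait_for_cmek_region` helper, the `absent` label, the 10-second interval, and the 30-attempt limit are illustrative assumptions:

```bash
# Hypothetical helper (assumes jq): polls until a region's CMEK status leaves
# "pending", then prints it. The interval and attempt limit are assumptions.
wait_for_cmek_region() {
  local region=$1 response state attempt
  for attempt in $(seq 1 30); do
    response=$(curl -sf "https://api.anthropic.com/v1/organizations/providers/google/projects/$PROJECT_NUMBER/data_controls" \
        -H 'anthropic-version: 2026-10-21' \
        -H 'anthropic-beta: google-managed-data-controls-2026-09-01' \
        -H "Authorization: Bearer $ANTHROPIC_API_KEY") || return 1
    # "absent" covers a disabled control or a region with no status entry.
    state=$(printf '%s\n' "$response" |
        jq -r --arg r "$region" '.cmek.status[$r].type // "absent"')
    if [ "$state" != pending ]; then
      echo "$state"
      return 0
    fi
    sleep 10
  done
  echo pending
  return 1  # still pending after the last attempt
}
```

Check the printed value rather than the exit status alone: `failed` and `suspended` also end the wait.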

## Organization › Users

### List Users

**GET** `/v1/organizations/users`

List the organization's members.

#### Query parameters

- `after_id: optional string`

  ID of the object to use as a cursor for pagination. When provided, returns the page of results immediately after this object.

- `before_id: optional string`

  ID of the object to use as a cursor for pagination. When provided, returns the page of results immediately before this object.

- `email: optional string`

  Filter by user email.

  format: email

- `limit: optional number`

  Number of items to return per page.

  Defaults to `20`. Ranges from `1` to `1000`.

  default: 20, minimum: 1, maximum: 1000

- `"roles[]": optional array of string`

  Filter to items whose `role` equals one of the supplied values. Repeat the parameter to supply several roles; an item matches if its `role` equals any of them.

  Accepted values depend on the organization type: Console and API organizations accept `user`, `developer`, `billing`, `admin`, and `claude_code_user`; Claude Enterprise organizations accept `user`, `owner`, `primary_owner`, `membership_admin`, and `managed`.
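
A minimal sketch of building a query string with a repeated `roles[]` parameter; `users_query` is a hypothetical helper, and it assumes the API decodes percent-encoded brackets as usual:

```bash
# Hypothetical helper: first argument is the limit, the rest are roles.
# Brackets are percent-encoded (%5B%5D) so curl does not read them as a URL glob.
users_query() {
  local query="limit=$1" role
  shift
  for role in "$@"; do
    query="$query&roles%5B%5D=$role"
  done
  printf '%s\n' "$query"
}

users_query 50 admin developer
# prints: limit=50&roles%5B%5D=admin&roles%5B%5D=developer
```

Append the result to the endpoint URL after a `?`, and quote the URL so the shell does not interpret `&`.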

#### Headers

- `"anthropic-version": optional string`

  The version of the Claude API you want to use.

  Read more about versioning and our version history [here](https://platform.claude.com/docs/en/api/versioning?sdk=http).

#### Returns

- `data: array of BetaOrganizationUser`

  - `type: "user"`

    Object type.

    For Users, this is always `"user"`.

    default: user

  - `id: string`

    ID of the User.

  - `added_at: string`

    RFC 3339 datetime string indicating when the User joined the Organization.

    format: date-time

  - `email: string`

    Email of the User.

  - `name: string`

    Name of the User.

  - `role: BetaOrganizationRole`

    Organization role of the User.

    - `"admin"`

    - `"billing"`

    - `"claude_code_user"`

    - `"developer"`

    - `"managed"`

    - `"membership_admin"`

    - `"owner"`

    - `"primary_owner"`

    - `"user"`

- `first_id: string or null`

  First ID in the `data` list. Can be used as the `before_id` for the previous page.

- `has_more: boolean`

  Indicates whether there are more results in the requested page direction.

- `last_id: string or null`

  Last ID in the `data` list. Can be used as the `after_id` for the next page.
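
One way to use `has_more` and `last_id` together is to page forward until the list is exhausted, as in this sketch. The function name `list_all_users` is hypothetical, and the pattern matching on the raw JSON is a shortcut that a real JSON parser should replace in production code.

```bash
# Hypothetical helper: prints each page of users as it is fetched.
list_all_users() {
  after=""
  while :; do
    # after_id is appended only once a cursor is known.
    page=$(curl -sS --fail \
        "https://api.anthropic.com/v1/organizations/users?limit=1000${after:+&after_id=$after}" \
        -H 'anthropic-version: 2026-10-21' \
        -H "Authorization: Bearer $ANTHROPIC_API_KEY") || return 1
    printf '%s\n' "$page"

    # Stop when the response does not report further results.
    case $page in
      *'"has_more":true'* | *'"has_more": true'*) ;;
      *) return 0 ;;
    esac

    # Use last_id as the cursor for the next page.
    after=$(printf '%s\n' "$page" | sed -n 's/.*"last_id": *"\([^"]*\)".*/\1/p')
    [ -n "$after" ] || return 1
  done
}
```

Paging backward works the same way with `first_id` passed as `before_id`.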

#### Example

```bash
curl https://api.anthropic.com/v1/organizations/users \
    -H 'anthropic-version: 2026-10-21' \
    -H "Authorization: Bearer $ANTHROPIC_API_KEY"
```

##### Response (200)

```json
{
  "data": [
    {
      "id": "user_01WxYzAbCdEfGhJkMnPqRsTu",
      "added_at": "2024-10-30T23:58:27.427722Z",
      "email": "user@example.com",
      "name": "Jane Doe",
      "role": "admin",
      "type": "user"
    }
  ],
  "first_id": "first_id",
  "has_more": true,
  "last_id": "last_id"
}
```

### Get User

**GET** `/v1/organizations/users/{user_id}`

Retrieve a member of the organization by user ID.

#### Path parameters

- `user_id: string`

  ID of the User.

#### Headers

- `"anthropic-version": optional string`

  The version of the Claude API you want to use.

  Read more about versioning and our version history [here](https://platform.claude.com/docs/en/api/versioning?sdk=http).

#### Returns

- `BetaOrganizationUser object`

  - `type: "user"`

    Object type.

    For Users, this is always `"user"`.

    default: user

  - `id: string`

    ID of the User.

  - `added_at: string`

    RFC 3339 datetime string indicating when the User joined the Organization.

    format: date-time

  - `email: string`

    Email of the User.

  - `name: string`

    Name of the User.

  - `role: BetaOrganizationRole`

    Organization role of the User.

    - `"admin"`

    - `"billing"`

    - `"claude_code_user"`

    - `"developer"`

    - `"managed"`

    - `"membership_admin"`

    - `"owner"`

    - `"primary_owner"`

    - `"user"`

#### Example

```bash
curl "https://api.anthropic.com/v1/organizations/users/$USER_ID" \
    -H 'anthropic-version: 2026-10-21' \
    -H "Authorization: Bearer $ANTHROPIC_API_KEY"
```

##### Response (200)

```json
{
  "id": "user_01WxYzAbCdEfGhJkMnPqRsTu",
  "added_at": "2024-10-30T23:58:27.427722Z",
  "email": "user@example.com",
  "name": "Jane Doe",
  "role": "admin",
  "type": "user"
}
```

### Update User

**POST** `/v1/organizations/users/{user_id}`

Update a member's organization role.

#### Path parameters

- `user_id: string`

  ID of the User.

#### Headers

- `"anthropic-version": optional string`

  The version of the Claude API you want to use.

  Read more about versioning and our version history [here](https://platform.claude.com/docs/en/api/versioning?sdk=http).

#### Body parameters

- `role: "billing" or "claude_code_user" or "developer" or 2 more`

  New role for the User.

  The accepted values depend on the organization type. Console and API organizations accept `user`, `developer`, `billing`, and `claude_code_user`; `admin` cannot be assigned through the API. Claude Enterprise organizations accept `user` and `managed`; changing a User's role to `managed` requires the `write:rbac_groups` scope in addition to `write:members`.

  - `"billing"`

  - `"claude_code_user"`

  - `"developer"`

  - `"managed"`

  - `"user"`
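
The per-organization rules for `role` can be checked on the client before sending the request, as in this sketch. The function name `update_user_role` and the labels `console` and `enterprise` are assumptions made for illustration, not API values.

```bash
# Hypothetical helper: update_user_role ORG_TYPE USER_ID ROLE
# ORG_TYPE is a local label (assumed): "console" covers Console and API organizations.
update_user_role() {
  org_type=$1
  user_id=$2
  role=$3
  case "$org_type:$role" in
    console:user | console:developer | console:billing | console:claude_code_user) ;;
    # Assigning managed also requires the write:rbac_groups scope.
    enterprise:user | enterprise:managed) ;;
    *)
      echo "role '$role' cannot be assigned in a $org_type organization" >&2
      return 2
      ;;
  esac
  curl "https://api.anthropic.com/v1/organizations/users/$user_id" \
      -H 'Content-Type: application/json' \
      -H 'anthropic-version: 2026-10-21' \
      -H "Authorization: Bearer $ANTHROPIC_API_KEY" \
      -d "{\"role\": \"$role\"}"
}
```

With this check, `update_user_role console "$USER_ID" admin` fails locally without sending a request, because `admin` cannot be assigned through the API.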

#### Returns

- `BetaOrganizationUser object`

  - `type: "user"`

    Object type.

    For Users, this is always `"user"`.

    default: user

  - `id: string`

    ID of the User.

  - `added_at: string`

    RFC 3339 datetime string indicating when the User joined the Organization.

    format: date-time

  - `email: string`

    Email of the User.

  - `name: string`

    Name of the User.

  - `role: BetaOrganizationRole`

    Organization role of the User.

    - `"admin"`

    - `"billing"`

    - `"claude_code_user"`

    - `"developer"`

    - `"managed"`

    - `"membership_admin"`

    - `"owner"`

    - `"primary_owner"`

    - `"user"`

#### Errors

Any method can also return the general [HTTP errors](https://platform.claude.com/docs/en/api/errors?sdk=http).

Each code below is the value of `error.details.error_code` in the response body.

- `sandbox_egress_restricted` (HTTP status 403)

  The request came from a Claude sandbox with restricted network access, which is not allowed to make this request. Send it from outside the sandbox, or from a sandbox with unrestricted network access.

#### Example

```bash
curl "https://api.anthropic.com/v1/organizations/users/$USER_ID" \
    -H 'Content-Type: application/json' \
    -H 'anthropic-version: 2026-10-21' \
    -H "Authorization: Bearer $ANTHROPIC_API_KEY" \
    -d '{
          "role": "user"
        }'
```

##### Response (200)

```json
{
  "id": "user_01WxYzAbCdEfGhJkMnPqRsTu",
  "added_at": "2024-10-30T23:58:27.427722Z",
  "email": "user@example.com",
  "name": "Jane Doe",
  "role": "admin",
  "type": "user"
}
```

### Remove User

**DELETE** `/v1/organizations/users/{user_id}`

Remove a member from the organization.

#### Path parameters

- `user_id: string`

  ID of the User.

#### Headers

- `"anthropic-version": optional string`

  The version of the Claude API you want to use.

  Read more about versioning and our version history [here](https://platform.claude.com/docs/en/api/versioning?sdk=http).

#### Returns

- `type: "user_deleted"`

  Deleted object type.

  For Users, this is always `"user_deleted"`.

  default: user_deleted

- `user_id: string`

  ID of the User.

- `id: string`

  **Deprecated**: Use `user_id` instead; `id` always has the same value.

  ID of the User.

#### Errors

Any method can also return the general [HTTP errors](https://platform.claude.com/docs/en/api/errors?sdk=http).

Each code below is the value of `error.details.error_code` in the response body.

- `cannot_remove_last_member` (HTTP status 400)

  The user is the organization's only member. Add another member before removing this one.

- `api_key_requester_unconfirmed` (HTTP status 403)

  The API could not confirm that this request came from your organization, so it refused a change to an API key. If you were updating an API key, the key did not change. If you were archiving a service account, it is archived, but some of its API keys are not. If you were removing a user, they are still a member, but they may be signed out and some of their API keys may be turned off. It is safe to send the same request again. If the error continues, contact Anthropic support and give them the `request_id` from this response.

- `sandbox_egress_restricted` (HTTP status 403)

  The request came from a Claude sandbox with restricted network access, which is not allowed to make this request. Send it from outside the sandbox, or from a sandbox with unrestricted network access.

- `concurrent_membership_change` (HTTP status 409)

  Another change to the organization's members is in progress. Retry the request once it completes.
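
Two of these codes, `concurrent_membership_change` and `api_key_requester_unconfirmed`, are described as retryable. A minimal sketch of a bounded retry follows. The function name `remove_user`, the limit of three attempts, and the delays are assumptions, and matching codes in the raw body stands in for proper JSON parsing.

```bash
# Hypothetical helper: remove_user USER_ID
remove_user() {
  user_id=$1
  attempt=1
  while :; do
    # --fail is omitted so that error bodies are still captured.
    body=$(curl -sS "https://api.anthropic.com/v1/organizations/users/$user_id" \
        -X DELETE \
        -H 'anthropic-version: 2026-10-21' \
        -H "Authorization: Bearer $ANTHROPIC_API_KEY") || return 1

    case $body in
      *'"user_deleted"'*)
        printf '%s\n' "$body"
        return 0
        ;;
      # Retryable codes continue to the retry logic after the case statement.
      *'"concurrent_membership_change"'* | *'"api_key_requester_unconfirmed"'*) ;;
      *)
        printf '%s\n' "$body" >&2
        return 1
        ;;
    esac

    # Assumed limit: give up after three attempts.
    if [ "$attempt" -ge 3 ]; then
      printf '%s\n' "$body" >&2
      return 1
    fi
    sleep $((attempt * 2))
    attempt=$((attempt + 1))
  done
}
```

Codes such as `cannot_remove_last_member` are not retried, since the same request would fail again until another member is added.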

#### Example

```bash
curl "https://api.anthropic.com/v1/organizations/users/$USER_ID" \
    -X DELETE \
    -H 'anthropic-version: 2026-10-21' \
    -H "Authorization: Bearer $ANTHROPIC_API_KEY"
```

##### Response (200)

```json
{
  "id": "user_01WxYzAbCdEfGhJkMnPqRsTu",
  "type": "user_deleted",
  "user_id": "user_01WxYzAbCdEfGhJkMnPqRsTu"
}
```

### Sign Out User

**POST** `/v1/organizations/users/{user_id}/sign_out`

Sign a member out of Claude everywhere, without removing them from the organization. This ends their sign-in sessions and removes their trusted devices wherever they use Claude, including other organizations and individual plans. It also ends the OAuth tokens issued to them for this organization, so apps such as Claude Code must sign in again.

A token can take up to an hour to stop working, though it almost always stops at once. The member keeps their role and can sign in again right away. To keep them out, remove them from the organization or, if your organization uses single sign-on, block them in your identity provider. Signing out does not end API keys, OAuth tokens that were not issued for this organization, or the member's Claude Code cloud sessions and routines.

You cannot sign out the organization's primary owner or the person your API key or token acts for. A request to sign out another owner, a member with owner permissions, or a membership admin may also be refused. A refused request returns a `400` or `403` error that says why. If the request returns `503`, send it again to finish signing the member out; anything already ended stays ended.

Every request must include the beta header `anthropic-beta: admin-user-sign-out-2026-10-08`. A request without it returns `400`. Sign-out is in beta for Claude Enterprise organizations. In an organization where it is not enabled, a request returns `400` with `error_code` `organization_not_enrolled_in_beta`. In a Claude Enterprise organization, an API key needs the `write:members` scope; a key without it gets `403`.
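
A minimal sketch of a sign-out call that sends the required beta header and resends the request on `503`. The function name `sign_out_user`, the limit of three attempts, and the delays are illustrative assumptions.

```bash
# Hypothetical helper: sign_out_user USER_ID
sign_out_user() {
  user_id=$1
  attempt=1
  while :; do
    # -w appends the HTTP status code on its own line after the body.
    response=$(curl -sS -w '\n%{http_code}' \
        "https://api.anthropic.com/v1/organizations/users/$user_id/sign_out" \
        -X POST \
        -H 'Content-Length: 0' \
        -H 'anthropic-version: 2026-10-21' \
        -H 'anthropic-beta: admin-user-sign-out-2026-10-08' \
        -H "Authorization: Bearer $ANTHROPIC_API_KEY") || return 1
    code=$(printf '%s\n' "$response" | tail -n 1)

    # Retry only on 503, up to an assumed limit of three attempts.
    if [ "$code" != 503 ] || [ "$attempt" -ge 3 ]; then
      break
    fi
    sleep $((attempt * 2))
    attempt=$((attempt + 1))
  done

  # Print the body without the status line; succeed only on 200.
  printf '%s\n' "$response" | sed '$d'
  [ "$code" = 200 ]
}
```

A `400` or `403` response is not retried, because it indicates a refusal rather than an unfinished sign-out.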

#### Path parameters

- `user_id: string`

  ID of the User.

#### Headers

- `"anthropic-version": optional string`

  The version of the Claude API you want to use.

  Read more about versioning and our version history [here](https://platform.claude.com/docs/en/api/versioning?sdk=http).

- `"anthropic-beta": array of AnthropicBeta`

  This endpoint is in beta: requests must send `admin-user-sign-out-2026-10-08` in this header.

  - `string`

  - `"computer-use-2024-10-22"`

  - `"computer-use-2025-01-24"`

  - `"output-128k-2025-02-19"`

  - `"mcp-client-2025-04-04"`

  - `"mcp-client-2025-11-20"`

  - `"dev-full-thinking-2025-05-14"`

  - `"interleaved-thinking-2025-05-14"`

  - `"code-execution-2025-05-22"`

  - `"context-1m-2025-08-07"`

  - `"context-management-2025-06-27"`

  - `"model-context-window-exceeded-2025-08-26"`

  - `"fast-mode-2026-02-01"`

  - `"output-300k-2026-03-24"`

  - `"user-profiles-2026-03-24"`

  - `"user-profiles-2026-08-18"`

  - `"user-profiles-2026-09-04"`

  - `"advisor-tool-2026-03-01"`

  - `"managed-agents-2026-04-01"`

  - `"dreaming-2026-04-21"`

  - `"thinking-token-count-2026-05-13"`

  - `"server-side-fallback-2026-06-01"`

  - `"server-side-fallback-2026-07-01"`

  - `"fallback-credit-2026-06-01"`

  - `"fallback-credit-2026-07-01"`

  - `"agent-memory-2026-07-22"`

  - `"mid-conversation-tool-changes-2026-07-01"`

  - `"compact-2026-01-12"`

  - `"computer-use-2025-11-24"`

  - `"mcp-tunnels-2026-06-22"`

  - `"structured-outputs-2025-11-13"`

  - `"task-budgets-2026-03-13"`

  - `"thinking-display-updates-2026-08-18"`

  - `"mid-conversation-output-config-2026-07-01"`

  - `"thinking-binding-controls-2026-08-01"`

  - `"mid-conversation-system-clear-at-2026-08-21"`

  - `"compact-2026-09-04"`

  - `"inline-tools-2026-09-15"`

  - `"mcp-client-2026-09-15"`

  - `"ce-plugins-2026-09-01"`

  - `"spend-limit-reads-2026-09-26"`

  - `"telemetry-destinations-2026-08-11"`

  - `"webhooks-2026-10-07"`

  - `"admin-user-sign-out-2026-10-08"`

  - `"message-threads-2026-08-12"`

  - `"analytics-usage-cost-2026-08-24"`

  - `"experimental-claude-tag-2026-10-21"`

  - `"admin-ip-allowlist-2026-10-22"`

  - `"ce-claude-code-managed-settings-2026-10-06"`

  - `"ce-connectors-2026-09-16"`

  - `"ce-project-tags-2026-10-09"`

  - `"efs-2026-10-01"`

  - `"google-managed-data-controls-2026-09-01"`

  - `"mcp-client-2026-11-21"`

  - `"platform-efs-attestation-2026-11-05"`

  - `"resumption-2026-10-08"`

  - `"thinking-display-titles-2026-12-01"`

  - `"user-profiles-billing-2026-10-01"`

#### Returns

- `BetaOrganizationUser object`

  - `type: "user"`

    Object type.

    For Users, this is always `"user"`.

    default: user

  - `id: string`

    ID of the User.

  - `added_at: string`

    RFC 3339 datetime string indicating when the User joined the Organization.

    format: date-time

  - `email: string`

    Email of the User.

  - `name: string`

    Name of the User.

  - `role: BetaOrganizationRole`

    Organization role of the User.

    - `"admin"`

    - `"billing"`

    - `"claude_code_user"`

    - `"developer"`

    - `"managed"`

    - `"membership_admin"`

    - `"owner"`

    - `"primary_owner"`

    - `"user"`

#### Errors

Any method can also return the general [HTTP errors](https://platform.claude.com/docs/en/api/errors?sdk=http).

Each code below is the value of `error.details.error_code` in the response body.

- `cannot_sign_out_primary_owner` (HTTP status 400)

  The member is the organization's primary owner, whom no API key or token can sign out.

- `cannot_sign_out_self` (HTTP status 400)

  The member is the user the API key or token belongs to.

- `organization_not_enrolled_in_beta` (HTTP status 400)

  The beta that the endpoint requires is not enabled for the organization. The message names the beta value.

- `cannot_sign_out_managed_member` (HTTP status 403)

  The member has the `managed` role, and this API key or token cannot sign them out. The error message says which keys and tokens can.

- `cannot_sign_out_membership_admin` (HTTP status 403)

  The member is a membership admin, and the person the API key or token belongs to is not allowed to sign out membership admins.

- `cannot_sign_out_owner` (HTTP status 403)

  The member is an owner or has owner permissions, and this API key or token cannot sign them out. In a Claude Enterprise organization, an API key with the `write:members` scope can.

- `cannot_sign_out_privileged_member` (HTTP status 403)

  This OAuth token cannot sign out a membership admin or a member whose roles grant owner, user management, or identity and access management permissions.

- `sandbox_egress_restricted` (HTTP status 403)

  The request came from a Claude sandbox with restricted network access, which is not allowed to make this request. Send it from outside the sandbox, or from a sandbox with unrestricted network access.
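
A script can branch on these codes to report what to do next. This sketch reads an error body from standard input and groups the codes by the kind of fix they call for. The function name `classify_sign_out_error` and the group labels are assumptions, and the `sed` expression assumes `error_code` appears once in the body.

```bash
# Hypothetical helper: reads an error response body on stdin, prints an assumed label.
classify_sign_out_error() {
  code=$(sed -n 's/.*"error_code": *"\([^"]*\)".*/\1/p')
  case $code in
    # No API key or token can sign out the primary owner.
    cannot_sign_out_primary_owner) echo "not-allowed" ;;
    # Remaining refusals depend on which key or token sent the request.
    cannot_sign_out_*) echo "credential" ;;
    organization_not_enrolled_in_beta) echo "beta-not-enabled" ;;
    sandbox_egress_restricted) echo "network" ;;
    *) echo "other" ;;
  esac
}
```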

#### Example

```bash
curl "https://api.anthropic.com/v1/organizations/users/$USER_ID/sign_out" \
    -X POST \
    -H 'Content-Length: 0' \
    -H 'anthropic-version: 2026-10-21' \
    -H 'anthropic-beta: admin-user-sign-out-2026-10-08' \
    -H "Authorization: Bearer $ANTHROPIC_API_KEY"
```

##### Response (200)

```json
{
  "id": "user_01WxYzAbCdEfGhJkMnPqRsTu",
  "added_at": "2024-10-30T23:58:27.427722Z",
  "email": "user@example.com",
  "name": "Jane Doe",
  "role": "admin",
  "type": "user"
}
```

## Organization › Workspaces

### List Workspaces

**GET** `/v1/organizations/workspaces`

List the organization's Workspaces.

#### Query parameters

- `after_id: optional string`

  ID of the object to use as a cursor for pagination. When provided, returns the page of results immediately after this object.

- `before_id: optional string`

  ID of the object to use as a cursor for pagination. When provided, returns the page of results immediately before this object.

- `"ids[]": optional array of string`

  Return only the Workspaces with these IDs. At most 100 IDs. `include_archived` and `include_default` still apply, and Workspaces the caller can't list are left out.

- `include_archived: optional boolean`

  Whether to include archived Workspaces in the response.

  default: false

- `include_default: optional boolean`

  Whether to include the organization's default Workspace in the response.

  default: false

- `limit: optional number`

  Number of items to return per page.

  Defaults to `20`. Ranges from `1` to `1000`.

  default: 20, minimum: 1, maximum: 1000

- `"user_profile_ids[]": optional array of string`

  Return only the Workspaces that have one of these user profiles (`uprof_...`) attached. At most 10 IDs. `before_id` isn't accepted with this filter; page forward with `after_id`.

  maxItems: 10
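
A minimal sketch of filtering by `user_profile_ids[]` while enforcing the 10-ID limit on the client. The function name `list_workspaces_by_profile` is hypothetical, and including archived Workspaces is an illustrative choice.

```bash
# Hypothetical helper: pass 1 to 10 user profile IDs as arguments.
list_workspaces_by_profile() {
  if [ "$#" -lt 1 ] || [ "$#" -gt 10 ]; then
    echo "expected between 1 and 10 user profile IDs, got $#" >&2
    return 2
  fi
  query="include_archived=true" # Assumed choice; the default is false.
  for profile_id in "$@"; do
    # %5B%5D encodes the brackets so curl does not treat them as a glob.
    query="$query&user_profile_ids%5B%5D=$profile_id"
  done
  curl "https://api.anthropic.com/v1/organizations/workspaces?$query" \
      -H 'anthropic-version: 2026-10-21' \
      -H "Authorization: Bearer $ANTHROPIC_API_KEY"
}
```

The `ids[]` filter can be built the same way, with a limit of 100 values.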

#### Headers

- `"anthropic-version": optional string`

  The version of the Claude API you want to use.

  Read more about versioning and our version history [here](https://platform.claude.com/docs/en/api/versioning?sdk=http).

- `"anthropic-beta": optional array of AnthropicBeta`

  Optional. Send `efs-2026-10-01` in this header to use this endpoint's beta features: additional parameters, accepted values, and response fields.

  - `string`

  - `"computer-use-2024-10-22"`

  - `"computer-use-2025-01-24"`

  - `"output-128k-2025-02-19"`

  - `"mcp-client-2025-04-04"`

  - `"mcp-client-2025-11-20"`

  - `"dev-full-thinking-2025-05-14"`

  - `"interleaved-thinking-2025-05-14"`

  - `"code-execution-2025-05-22"`

  - `"context-1m-2025-08-07"`

  - `"context-management-2025-06-27"`

  - `"model-context-window-exceeded-2025-08-26"`

  - `"fast-mode-2026-02-01"`

  - `"output-300k-2026-03-24"`

  - `"user-profiles-2026-03-24"`

  - `"user-profiles-2026-08-18"`

  - `"user-profiles-2026-09-04"`

  - `"advisor-tool-2026-03-01"`

  - `"managed-agents-2026-04-01"`

  - `"dreaming-2026-04-21"`

  - `"thinking-token-count-2026-05-13"`

  - `"server-side-fallback-2026-06-01"`

  - `"server-side-fallback-2026-07-01"`

  - `"fallback-credit-2026-06-01"`

  - `"fallback-credit-2026-07-01"`

  - `"agent-memory-2026-07-22"`

  - `"mid-conversation-tool-changes-2026-07-01"`

  - `"compact-2026-01-12"`

  - `"computer-use-2025-11-24"`

  - `"mcp-tunnels-2026-06-22"`

  - `"structured-outputs-2025-11-13"`

  - `"task-budgets-2026-03-13"`

  - `"thinking-display-updates-2026-08-18"`

  - `"mid-conversation-output-config-2026-07-01"`

  - `"thinking-binding-controls-2026-08-01"`

  - `"mid-conversation-system-clear-at-2026-08-21"`

  - `"compact-2026-09-04"`

  - `"inline-tools-2026-09-15"`

  - `"mcp-client-2026-09-15"`

  - `"ce-plugins-2026-09-01"`

  - `"spend-limit-reads-2026-09-26"`

  - `"telemetry-destinations-2026-08-11"`

  - `"webhooks-2026-10-07"`

  - `"admin-user-sign-out-2026-10-08"`

  - `"message-threads-2026-08-12"`

  - `"analytics-usage-cost-2026-08-24"`

  - `"experimental-claude-tag-2026-10-21"`

  - `"admin-ip-allowlist-2026-10-22"`

  - `"ce-claude-code-managed-settings-2026-10-06"`

  - `"ce-connectors-2026-09-16"`

  - `"ce-project-tags-2026-10-09"`

  - `"efs-2026-10-01"`

  - `"google-managed-data-controls-2026-09-01"`

  - `"mcp-client-2026-11-21"`

  - `"platform-efs-attestation-2026-11-05"`

  - `"resumption-2026-10-08"`

  - `"thinking-display-titles-2026-12-01"`

  - `"user-profiles-billing-2026-10-01"`

#### Returns

- `data: array of BetaWorkspace`

  - `type: "workspace"`

    Object type.

    For Workspaces, this is always `"workspace"`.

    default: workspace

  - `id: string`

    ID of the Workspace.

  - `archived_at: string or null`

    RFC 3339 datetime string indicating when the Workspace was archived, or `null` if the Workspace is not archived.

    format: date-time

  - `compartment_id: string`

    Identifier for this Workspace's encryption compartment. When you configure an
    AWS KMS customer-managed encryption key (CMEK) that isn't bound to a user
    profile, reference this value in your KMS key-policy condition so the key is
    scoped to this compartment. On GCP and Azure, Anthropic enforces the compartment
    binding automatically; you do not need to reference this value in your key
    configuration. See the CMEK integration guide for the required key
    configuration. Unless your organization is on Claude Platform on AWS, that
    configuration includes a separate value used during key validation. On Claude
    Platform on AWS there is no separate validation value: your organization's own
    key is validated against this Workspace's value when the key is attached. If the
    key policy uses the compartment condition, add this value to the policy before
    attaching the key.

  - `created_at: string`

    RFC 3339 datetime string indicating when the Workspace was created.

    format: date-time

  - `data_residency: BetaDataResidency`

    Data residency configuration.

    - `allowed_inference_geos: array of BetaAllowedInferenceGeo or "unrestricted"`

      Permitted inference geo values. `"unrestricted"` means all geos are allowed.

      - `Geos = array of BetaAllowedInferenceGeo`

        - `"global"`

        - `"us"`

      - `"unrestricted"`

    - `default_inference_geo: "global" or "us"`

      Default inference geo applied when requests omit the parameter.

      - `"global"`

      - `"us"`

    - `workspace_geo: "us"`

      Geographic region for Workspace data storage. Immutable after creation.

  - `display_color: string`

    Hex color code representing the Workspace in the Anthropic Console.

  - `external_key_id: string or null`

    ID of the customer-managed encryption key (CMEK) configuration to use for this
    Workspace. Setting this field requires CMEK to be enabled for your
    organization. When set, data stored for this Workspace is encrypted with the
    referenced key. Create key configurations with the External Keys API. On
    Claude Platform on AWS the value for an AWS KMS key is the key's ARN, and your
    organization's own key must be a single-Region key in the same Region as the
    Workspace. If that key is outside the Workspace's AWS account, it can be attached
    only by updating an active Workspace. On Claude Platform on AWS the key is
    validated against this Workspace when it is attached, so a key-policy problem is
    reported as an error on the request that attaches it. This field is write-once:
    once a key is attached to a Workspace, it cannot be detached or replaced. To
    rotate key material, rotate
    the underlying key on your cloud KMS; the `external_key_id` stays the same.

  - `name: string`

    Name of the Workspace.

  - `tags: map[string]`

    User-defined tags as string key-value pairs. Keys may not begin with `anthropic`.

  - `user_profile_id: string or null`

    ID of the user profile attached to the Workspace, or `null` if it has none. Every inference request through a Workspace that has a user profile must name that profile.

  - `inference_data_privacy: optional BetaInferenceDataPrivacy`

    Where the Workspace's retained inference data and transcript copies go, and whether Anthropic's human review applies. The API returns this object only if you send `efs-2026-10-01` in the `anthropic-beta` header. The object includes `safeguards_storage` even if your organization doesn't have External Storage enabled. Each of the object's other fields appears only if the corresponding feature is enabled.

    - `human_review: optional BetaAnthropicHumanReview`

      The Workspace's human review setting. Human review is off only while this is `disabled` and Anthropic's approval stands.

      - `type: "disabled" or "enabled"`

        - `"disabled"`

        - `"enabled"`

    - `safeguards_storage: optional BetaStorageMember`

      Where the data Anthropic's safeguards systems retain for the Workspace goes. `external` sends it to the External Storage that `external_storage_id` names. `internal` means no External Storage: it goes to Anthropic's storage or, on a cloud provider's platform, to that provider's storage. `none` means that the organization's zero data retention applies, even if External Storage is still attached. A recent change may not have taken effect yet.

      - `BetaInternalStorage object`

        No External Storage for this purpose.

        - `type: "internal"`

          default: internal

      - `BetaExternalStorageMember object`

        The organization's External Storage that `external_storage_id` names.

        - `type: "external"`

          default: external

        - `external_storage_id: string`

          The External Storage ID, which starts with `estrg_`. Through Claude Platform on AWS, storage whose `provider_config.type` is `aws` has its bucket ARN as its ID instead: `arn:<partition>:s3:::<bucket_name>`, where `<partition>` is the partition of the bucket's region.

      - `BetaNoStorage object`

        The organization's zero data retention applies. For `safeguards_storage` only.

        - `type: "none"`

          default: none

    - `transcripts_storage: optional BetaStorageMember`

      Where copies of the Workspace's transcripts and its cases (Anthropic's safety findings about those transcripts) go. `external` sends them to the External Storage that `external_storage_id` names. `internal` means no External Storage, so no copies are made. A recent change may not have taken effect yet.

- `first_id: string or null`

  First ID in the `data` list. Can be used as the `before_id` for the previous page.

- `has_more: boolean`

  Indicates whether there are more results in the requested page direction.

- `last_id: string or null`

  Last ID in the `data` list. Can be used as the `after_id` for the next page.

#### Example

```bash
curl https://api.anthropic.com/v1/organizations/workspaces \
    -H 'anthropic-version: 2026-10-21' \
    -H 'anthropic-beta: efs-2026-10-01' \
    -H "Authorization: Bearer $ANTHROPIC_API_KEY"
```

##### Response (200)

```json
{
  "data": [
    {
      "id": "wrkspc_01AbCdEfGhJkLmNpQrStUvWx",
      "archived_at": "2024-11-01T23:59:27.427722Z",
      "compartment_id": "f8a7b6c5-4d3e-4f1a-8b9c-0d1e2f3a4b5c",
      "created_at": "2024-10-30T23:58:27.427722Z",
      "data_residency": {
        "allowed_inference_geos": "unrestricted",
        "default_inference_geo": "global",
        "workspace_geo": "us"
      },
      "display_color": "#6C5BB9",
      "external_key_id": "ekey_01SDCCSbTxrXDpWc1phhtcfK",
      "name": "Workspace Name",
      "tags": {
        "env": "prod",
        "team": "platform"
      },
      "type": "workspace",
      "user_profile_id": "uprof_01SDCCSbTxrXDpWc1phhtcfK",
      "inference_data_privacy": {
        "human_review": {
          "type": "disabled"
        },
        "safeguards_storage": {
          "type": "internal"
        },
        "transcripts_storage": {
          "type": "internal"
        }
      }
    }
  ],
  "first_id": "first_id",
  "has_more": true,
  "last_id": "last_id"
}
```

#### Example (Claude Platform on AWS)

```bash
curl "https://aws-external-anthropic.$AWS_REGION.api.aws/v1/organizations/workspaces" \
    -H 'anthropic-version: 2026-10-21' \
    --aws-sigv4 "aws:amz:$AWS_REGION:aws-external-anthropic" \
    --user "$AWS_ACCESS_KEY_ID:$AWS_SECRET_ACCESS_KEY" \
    -H "x-amz-security-token: $AWS_SESSION_TOKEN" \
    -H "anthropic-workspace-id: $ANTHROPIC_AWS_WORKSPACE_ID"
```

#### Example (Google Cloud, Anthropic managed)

```bash
curl "https://claude.googleapis.com/v1/projects/$ANTHROPIC_GOOGLE_CLOUD_PROJECT/locations/global/claudeOrganization/invoke/v1/organizations/workspaces" \
    -H 'anthropic-version: 2026-10-21' \
    -H "Authorization: Bearer $(gcloud auth application-default print-access-token)"
```

### Create Workspace

**POST** `/v1/organizations/workspaces`

Create a Workspace in the organization.
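
A minimal sketch of a request that restricts inference to the `us` geo and checks `display_color` against its documented pattern first. The function name `create_us_workspace` and the Workspace name `US Workspace` are illustrative assumptions.

```bash
# Hypothetical helper: create_us_workspace HEX_COLOR
create_us_workspace() {
  color=$1
  if ! printf '%s\n' "$color" | grep -Eq '^#[0-9A-Fa-f]{6}$'; then
    echo "display_color must look like #6C5BB9" >&2
    return 2
  fi
  # default_inference_geo must be in allowed_inference_geos, so it is set to us
  # instead of keeping its default of global. The name value is an assumption.
  curl https://api.anthropic.com/v1/organizations/workspaces \
      -H 'Content-Type: application/json' \
      -H 'anthropic-version: 2026-10-21' \
      -H "Authorization: Bearer $ANTHROPIC_API_KEY" \
      -d '{
            "name": "US Workspace",
            "display_color": "'"$color"'",
            "data_residency": {
              "workspace_geo": "us",
              "allowed_inference_geos": ["us"],
              "default_inference_geo": "us"
            }
          }'
}
```

Quote the argument when calling it, as in `create_us_workspace '#6C5BB9'`, so the shell does not read `#` as the start of a comment.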

#### Headers

- `"anthropic-version": optional string`

  The version of the Claude API you want to use.

  Read more about versioning and our version history [here](https://platform.claude.com/docs/en/api/versioning?sdk=http).

- `"anthropic-beta": optional array of AnthropicBeta`

  Optional header that specifies one or more beta versions to use.

  - `string`

  - `"computer-use-2024-10-22"`

  - `"computer-use-2025-01-24"`

  - `"output-128k-2025-02-19"`

  - `"mcp-client-2025-04-04"`

  - `"mcp-client-2025-11-20"`

  - `"dev-full-thinking-2025-05-14"`

  - `"interleaved-thinking-2025-05-14"`

  - `"code-execution-2025-05-22"`

  - `"context-1m-2025-08-07"`

  - `"context-management-2025-06-27"`

  - `"model-context-window-exceeded-2025-08-26"`

  - `"fast-mode-2026-02-01"`

  - `"output-300k-2026-03-24"`

  - `"user-profiles-2026-03-24"`

  - `"user-profiles-2026-08-18"`

  - `"user-profiles-2026-09-04"`

  - `"advisor-tool-2026-03-01"`

  - `"managed-agents-2026-04-01"`

  - `"dreaming-2026-04-21"`

  - `"thinking-token-count-2026-05-13"`

  - `"server-side-fallback-2026-06-01"`

  - `"server-side-fallback-2026-07-01"`

  - `"fallback-credit-2026-06-01"`

  - `"fallback-credit-2026-07-01"`

  - `"agent-memory-2026-07-22"`

  - `"mid-conversation-tool-changes-2026-07-01"`

  - `"compact-2026-01-12"`

  - `"computer-use-2025-11-24"`

  - `"mcp-tunnels-2026-06-22"`

  - `"structured-outputs-2025-11-13"`

  - `"task-budgets-2026-03-13"`

  - `"thinking-display-updates-2026-08-18"`

  - `"mid-conversation-output-config-2026-07-01"`

  - `"thinking-binding-controls-2026-08-01"`

  - `"mid-conversation-system-clear-at-2026-08-21"`

  - `"compact-2026-09-04"`

  - `"inline-tools-2026-09-15"`

  - `"mcp-client-2026-09-15"`

  - `"ce-plugins-2026-09-01"`

  - `"spend-limit-reads-2026-09-26"`

  - `"telemetry-destinations-2026-08-11"`

  - `"webhooks-2026-10-07"`

  - `"admin-user-sign-out-2026-10-08"`

  - `"message-threads-2026-08-12"`

  - `"analytics-usage-cost-2026-08-24"`

  - `"experimental-claude-tag-2026-10-21"`

  - `"admin-ip-allowlist-2026-10-22"`

  - `"ce-claude-code-managed-settings-2026-10-06"`

  - `"ce-connectors-2026-09-16"`

  - `"ce-project-tags-2026-10-09"`

  - `"efs-2026-10-01"`

  - `"google-managed-data-controls-2026-09-01"`

  - `"mcp-client-2026-11-21"`

  - `"platform-efs-attestation-2026-11-05"`

  - `"resumption-2026-10-08"`

  - `"thinking-display-titles-2026-12-01"`

  - `"user-profiles-billing-2026-10-01"`
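
The `efs-2026-10-01` value is required to set the `inference_data_privacy` body parameter. This sketch sends transcript copies to an existing External Storage and leaves the other fields at their defaults. It assumes External Storage is enabled for the organization and that the credential is an OAuth token or an API key belonging to a user or service account. The function name and the Workspace name are hypothetical.

```bash
# Hypothetical helper: create_workspace_with_transcript_storage EXTERNAL_STORAGE_ID
# Assumes the ID refers to External Storage that already exists.
create_workspace_with_transcript_storage() {
  storage_id=$1
  # human_review and safeguards_storage are omitted, so their defaults apply.
  curl https://api.anthropic.com/v1/organizations/workspaces \
      -H 'Content-Type: application/json' \
      -H 'anthropic-version: 2026-10-21' \
      -H 'anthropic-beta: efs-2026-10-01' \
      -H "Authorization: Bearer $ANTHROPIC_API_KEY" \
      -d '{
            "name": "Audited Workspace",
            "inference_data_privacy": {
              "transcripts_storage": {
                "type": "external",
                "external_storage_id": "'"$storage_id"'"
              }
            }
          }'
}
```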

#### Body parameters

- `name: string`

  Name of the Workspace.

  minLength: 1, maxLength: 255

- `data_residency: optional BetaDataResidencyCreateConfig or null`

  Data residency configuration for the Workspace. If omitted, defaults to `workspace_geo: "us"`, `allowed_inference_geos: "unrestricted"`, and `default_inference_geo: "global"`.

  - `allowed_inference_geos: optional array of BetaAllowedInferenceGeo or "unrestricted" or null`

    Permitted inference geo values. Pass a list of specific geos, or the string `"unrestricted"` to allow all geos. Defaults to `"unrestricted"` if omitted.

    - `Geos = array of BetaAllowedInferenceGeo`

      - `"global"`

      - `"us"`

    - `"unrestricted"`

  - `default_inference_geo: optional "global" or "us" or null`

    Default inference geo applied when requests omit the parameter. Defaults to `"global"` if omitted. Must be a member of `allowed_inference_geos` unless `allowed_inference_geos` is `"unrestricted"`.

    - `"global"`

    - `"us"`

  - `workspace_geo: optional "us" or null`

    Geographic region for Workspace data storage. Immutable after creation. Defaults to `"us"` if omitted.

- `display_color: optional string or null`

  Hex color code representing the Workspace in the Anthropic Console.

  maxLength: 7, pattern: ^#[0-9A-Fa-f]{6}$

- `external_key_id: optional string or null`

  ID of the customer-managed encryption key (CMEK) configuration to use for this
  Workspace. Setting this field requires CMEK to be enabled for your
  organization. When set, data stored for this Workspace is encrypted with the
  referenced key. Create key configurations with the External Keys API. On
  Claude Platform on AWS the value for an AWS KMS key is the key's ARN, and your
  organization's own key must be a single-Region key in the same Region as the
  Workspace. If that key is outside the Workspace's AWS account, it can be attached
  only by updating an active Workspace. On Claude Platform on AWS the key is
  validated against this Workspace when it is attached, so a key-policy problem is
  reported as an error on this request. This field is write-once: once a key is
  attached to a Workspace, it cannot be detached or replaced. To rotate key material, rotate
  the underlying key on your cloud KMS; the `external_key_id` stays the same.

- `inference_data_privacy: optional BetaInferenceDataPrivacyCreateParam`

  Where the Workspace's retained inference data and transcript copies go, and whether Anthropic's human review applies. Requires `efs-2026-10-01` in the `anthropic-beta` header. The field can't be null. If you omit it, `human_review` defaults to `enabled`, and both `safeguards_storage` and `transcripts_storage` default to `internal`. With zero data retention, `safeguards_storage` defaults to `none` instead. To set this field, use an OAuth token or an API key that belongs to a user or a service account. An Admin API key can only set `safeguards_storage` to `none`, and only if the organization is on zero data retention and the change doesn't detach storage.

  - `human_review: optional BetaAnthropicHumanReviewParam`

    Whether Anthropic's human review applies to the Workspace. Setting `disabled` requires Anthropic's approval. Defaults to `enabled` when omitted. Cannot be null.

    - `type: "disabled" or "enabled"`

      - `"disabled"`

      - `"enabled"`

  - `safeguards_storage: optional BetaStorageMemberParam`

    Where the data that Anthropic's safeguards systems retain for the Workspace goes. `external` sends it, once the attachment takes effect, to the External Storage that `external_storage_id` names. `internal` means no External Storage: the data goes to Anthropic's storage or, on a cloud provider's platform, to that provider's storage. Organizations with zero data retention must use the Console to change to `internal`. For these organizations, `none` turns retention off and detaches this field's External Storage, while changing to `external` turns retention on. If an existing Workspace can't change to `external`, create a new one with that storage. Defaults to `internal` when omitted, or to `none` with zero data retention. Cannot be null.

    - `BetaInternalStorageParam object`

      No External Storage for this purpose.

      - `type: "internal"`

    - `BetaExternalStorageMemberParam object`

      The organization's External Storage that `external_storage_id` names.

      - `type: "external"`

      - `external_storage_id: string`

        The External Storage ID, which starts with `estrg_`. Through Claude Platform on AWS, storage whose `provider_config.type` is `aws` has its bucket ARN as its ID instead: `arn:<partition>:s3:::<bucket_name>`, where `<partition>` is the partition of the bucket's region.

    - `BetaNoStorageParam object`

      The organization's zero data retention applies. For `safeguards_storage` only.

      - `type: "none"`

  - `transcripts_storage: optional BetaStorageMemberParam`

    Where copies of the Workspace's transcripts and its cases (Anthropic's safety findings about those transcripts) go. `external` sends them, once the attachment takes effect, to the External Storage that `external_storage_id` names. `internal` means no External Storage, so no copies are made. Defaults to `internal` when omitted. Cannot be null.

- `tags: optional map[string] or null`

  User-defined tags as string key-value pairs. Keys may not begin with `anthropic`.

- `user_profile_id: optional string or null`

  ID of a user profile to attach to the Workspace. Every inference request through the Workspace must then name this user profile; the API rejects a request that names none or a different one. The user profile can't be replaced or removed later, and it can't be deleted until every Workspace that has it is archived.
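
Some of these constraints can be checked locally before the request is sent. The following is a minimal sketch, not part of the API: the helper names are hypothetical. The server remains the authority, and `transcripts_storage_required` may not apply to every Workspace.

```bash
# Hypothetical helper: succeeds when $1 matches the display_color pattern.
valid_display_color() {
  printf '%s\n' "$1" | grep -Eq '^#[0-9A-Fa-f]{6}$'
}

# Hypothetical helper: fails when a tag key begins with "anthropic".
valid_tag_key() {
  case "$1" in
    anthropic*) return 1 ;;
    *) return 0 ;;
  esac
}

# Hypothetical helper: prints the error code a combination of privacy
# settings could trigger, or "ok".
# Arguments: human_review type, safeguards_storage type, transcripts_storage type.
check_privacy() {
  if [ "$1" = enabled ] && [ "$2" = external ]; then
    echo human_review_on_with_external_storage
  elif [ "$1" = disabled ] && [ "$3" != external ]; then
    echo transcripts_storage_required
  else
    echo ok
  fi
}

check_privacy enabled external internal  # prints human_review_on_with_external_storage
```

These checks matter most when the same request also sets `external_key_id` or `user_profile_id`, since neither can be changed afterward.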

#### Returns

- `BetaWorkspace object`

  - `type: "workspace"`

    Object type.

    For Workspaces, this is always `"workspace"`.

    default: workspace

  - `id: string`

    ID of the Workspace.

  - `archived_at: string or null`

    RFC 3339 datetime string indicating when the Workspace was archived, or `null` if the Workspace is not archived.

    format: date-time

  - `compartment_id: string`

    Identifier for this Workspace's encryption compartment. When you configure an
    AWS KMS customer-managed encryption key (CMEK) that isn't bound to a user
    profile, reference this value in your KMS key-policy condition so the key is
    scoped to this compartment. On GCP and Azure, Anthropic enforces the compartment
    binding automatically; you do not need to reference this value in your key
    configuration. See the CMEK integration guide for the required key
    configuration. Unless your organization is on Claude Platform on AWS, that
    configuration includes a separate value used during key validation. On Claude
    Platform on AWS, there is no separate validation value: your organization's own
    key is validated against this Workspace's own value when it is attached. If the
    key's policy uses the compartment condition, add this value to the policy before
    attaching the key.

  - `created_at: string`

    RFC 3339 datetime string indicating when the Workspace was created.

    format: date-time

  - `data_residency: BetaDataResidency`

    Data residency configuration.

    - `allowed_inference_geos: array of BetaAllowedInferenceGeo or "unrestricted"`

      Permitted inference geo values. `"unrestricted"` means all geos are allowed.

      - `Geos = array of BetaAllowedInferenceGeo`

        - `"global"`

        - `"us"`

      - `"unrestricted"`

    - `default_inference_geo: "global" or "us"`

      Default inference geo applied when requests omit the parameter.

      - `"global"`

      - `"us"`

    - `workspace_geo: "us"`

      Geographic region for Workspace data storage. Immutable after creation.

  - `display_color: string`

    Hex color code representing the Workspace in the Anthropic Console.

  - `external_key_id: string or null`

    ID of the customer-managed encryption key (CMEK) configuration to use for this
    Workspace. Setting this field requires CMEK to be enabled for your
    organization. When set, data stored for this Workspace is encrypted with the
    referenced key. Create key configurations with the External Keys API.

    On Claude Platform on AWS, the value for an AWS KMS key is the key's ARN, and your
    organization's own key must be a single-Region key in the same Region as the
    Workspace. If that key is outside the Workspace's AWS account, you can attach it
    only by updating an active Workspace. On that platform, the key is validated
    against this Workspace when it is attached, so a key-policy problem is reported
    as an error on this request.

    This field is write-once: after a key is attached to a Workspace, it cannot be
    detached or replaced. To rotate key material, rotate the underlying key in your
    cloud KMS; the `external_key_id` stays the same.

  - `name: string`

    Name of the Workspace.

  - `tags: map[string]`

    User-defined tags as string key-value pairs. Keys may not begin with `anthropic`.

  - `user_profile_id: string or null`

    ID of the user profile attached to the Workspace, or `null` if it has none. Every inference request through a Workspace that has a user profile must name that profile.

  - `inference_data_privacy: optional BetaInferenceDataPrivacy`

    Where the Workspace's retained inference data and transcript copies go, and whether Anthropic's human review applies. The API returns this object only if you send `efs-2026-10-01` in the `anthropic-beta` header. The object includes `safeguards_storage` even if your organization doesn't have External Storage enabled. Each of the object's other fields appears only if the corresponding feature is enabled.

    - `human_review: optional BetaAnthropicHumanReview`

      The Workspace's human review setting. Human review is off only while this is `disabled` and Anthropic's approval stands.

      - `type: "disabled" or "enabled"`

        - `"disabled"`

        - `"enabled"`

    - `safeguards_storage: optional BetaStorageMember`

      Where the data that Anthropic's safeguards systems retain for the Workspace goes. `external` sends it to the External Storage that `external_storage_id` names. `internal` means no External Storage: the data goes to Anthropic's storage or, on a cloud provider's platform, to that provider's storage. `none` means that the organization's zero data retention applies, even if External Storage is still attached. A recent change may not have taken effect yet.

      - `BetaInternalStorage object`

        No External Storage for this purpose.

        - `type: "internal"`

          default: internal

      - `BetaExternalStorageMember object`

        The organization's External Storage that `external_storage_id` names.

        - `type: "external"`

          default: external

        - `external_storage_id: string`

          The External Storage ID, which starts with `estrg_`. Through Claude Platform on AWS, storage whose `provider_config.type` is `aws` has its bucket ARN as its ID instead: `arn:<partition>:s3:::<bucket_name>`, where `<partition>` is the partition of the bucket's region.

      - `BetaNoStorage object`

        The organization's zero data retention applies. For `safeguards_storage` only.

        - `type: "none"`

          default: none

    - `transcripts_storage: optional BetaStorageMember`

      Where copies of the Workspace's transcripts and its cases (Anthropic's safety findings about those transcripts) go. `external` sends them to the External Storage that `external_storage_id` names. `internal` means no External Storage, so no copies are made. A recent change may not have taken effect yet.
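
A client reading `safeguards_storage` has three documented types to handle, plus the case where the whole object is absent. One possible way to branch on them is sketched here; `describe_safeguards` is a hypothetical helper, and the commented usage assumes `jq` is installed and the response is saved in a file named `workspace.json`.

```bash
# Hypothetical helper: summarizes where retained safeguards data goes.
# Arguments: safeguards_storage type (may be empty), external_storage_id (optional).
describe_safeguards() {
  case "$1" in
    external) printf 'External Storage %s\n' "$2" ;;
    internal) echo "Anthropic or cloud provider storage" ;;
    none) echo "zero data retention applies" ;;
    # An empty type suggests the beta header was not sent with the request.
    "") echo "unknown: send efs-2026-10-01 in anthropic-beta" ;;
    *) echo "unrecognized type: $1" >&2; return 1 ;;
  esac
}

# Assumed usage with jq and a saved response:
# type=$(jq -r '.inference_data_privacy.safeguards_storage.type // empty' workspace.json)
# id=$(jq -r '.inference_data_privacy.safeguards_storage.external_storage_id // empty' workspace.json)
# describe_safeguards "$type" "$id"
```

Treat the result as the configured setting, since a recent change may not have taken effect yet.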

#### Errors

Any method can also return the general [HTTP errors](https://platform.claude.com/docs/en/api/errors?sdk=http).

Each code below is the value of `error.details.error_code` in the response body.

- `access_transparency_required` (HTTP status 400)

  The request needs Access Transparency, which is off, and the request can't turn it on. The error's `message` says what to do next.

- `approval_required` (HTTP status 400)

  Turning human review off needs Anthropic's approval for the organization, and the organization doesn't have it. Contact Anthropic support to request approval.

- `baa_confirmation_required` (HTTP status 400)

  The organization has a Business Associate Agreement (BAA), which does not cover Enterprise Frontier Safeguards, so the request changed nothing. Make the change in the Claude Console and confirm that no protected health information (PHI) will be sent to the Workspace.

- `external_key_validation_failed` (HTTP status 400)

  The External Key failed Anthropic's validation, so the request was refused. The error's `message` gives the reason, if there is one.

- `external_key_validation_timed_out` (HTTP status 400)

  Anthropic's validation of the External Key did not finish in time, so the request was refused. Wait a moment, then send the request again.

- `external_storage_not_available` (HTTP status 400)

  External Storage isn't available for this Workspace, so only `internal` storage is accepted. The error's `message` says why.

- `grant_required` (HTTP status 400)

  Anthropic has not approved External Storage for the organization, the Workspace, or (for storage bound to a user profile) that user profile. Contact your Anthropic account team.

- `human_review_not_available` (HTTP status 400)

  Human review can't be set as requested on this Workspace, so the request changed nothing. The error's `message` says what to do instead.

- `human_review_on_with_external_storage` (HTTP status 400)

  The request would leave the Workspace with `inference_data_privacy.safeguards_storage` set to External Storage and `inference_data_privacy.human_review` enabled. Anthropic doesn't offer human review of data in a customer's own storage. Set `human_review` to `disabled`, or `safeguards_storage` to `internal`.

- `invalid_storage_arn` (HTTP status 400)

  On Claude Platform on AWS, the External Storage ID in the request is neither a bucket ARN nor an `estrg_` ID, or is the `estrg_` ID of AWS storage. Name AWS storage by its bucket ARN, `arn:<partition>:s3:::<bucket_name>`, which responses return as its `id`.

- `key_profile_mismatch` (HTTP status 400)

  After this request, the External Key and the Workspace would not have the same user profile. A key and its Workspace must have the same user profile, or both must have none.

- `organization_not_eligible` (HTTP status 400)

  The feature isn't offered to this organization. The error's `message` names the kind of organization or, when it names none, says to contact your Anthropic account team.

- `storage_capacity_reached` (HTTP status 400)

  Anthropic has no room for this External Storage at the moment. Contact your Anthropic account team.

- `storage_not_attachable` (HTTP status 400)

  This External Storage can't be attached to the setting named in `field`. The error's `message` says why.

- `storage_profile_mismatch` (HTTP status 400)

  The Workspace's storage and its user profile don't match: the Workspace and its storage must have the same user profile, or both must have none.

- `storage_verification_failed` (HTTP status 400)

  The External Storage failed verification, so the request changed nothing. `failed_checks` lists what to fix.

- `transcripts_storage_required` (HTTP status 400)

  The request would leave the Workspace with `inference_data_privacy.human_review` disabled and `inference_data_privacy.transcripts_storage` not set to External Storage. With human review disabled, the organization reviews its own flagged requests, and for this Workspace it can receive them only in that storage.

- `user_profile_not_found` (HTTP status 400)

  The request depends on a user profile that does not exist in the organization or is no longer active. The request either names this user profile by ID, or names a resource, such as an External Key, that is bound to it.

- `workspace_policy_violation` (HTTP status 400)

  The request breaks the organization's Workspace Policy. The error's `message` says which rule it broke; an organization admin can see and change the policy in the Console.

- `sandbox_egress_restricted` (HTTP status 403)

  The request came from a Claude sandbox with restricted network access, which is not allowed to make this request. Send it from outside the sandbox, or from a sandbox with unrestricted network access.

- `external_key_changed` (HTTP status 409)

  The External Key changed while the request was validating it. Send the request again.

- `authorization_check_unavailable` (HTTP status 503)

  One of the organization's approvals from Anthropic could not be read, so the request changed nothing. Retry the request, waiting for the `Retry-After` delay if the response gives one.

- `workspace_created_incomplete` (HTTP status 503)

  The Workspace was created, but part of the request did not take effect or may not have taken effect. Don't send the create request again. The error's `message` says what to do with the Workspace at `workspace_id`.
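
The HTTP status alone doesn't say whether a retry is safe: the two 503 codes call for opposite actions, and one 400 code is retryable. A minimal sketch of branching on `error.details.error_code` follows; the function name and the action labels it prints are hypothetical, and the grouping only reflects the descriptions above.

```bash
# Hypothetical helper: maps an error_code to a suggested next step.
next_step() {
  case "$1" in
    # Documented as safe to send again.
    external_key_validation_timed_out|external_key_changed) echo retry ;;
    # Retry, honoring the Retry-After header when present.
    authorization_check_unavailable) echo retry_after_delay ;;
    # The Workspace already exists, so the create request must not be resent.
    workspace_created_incomplete) echo do_not_resend ;;
    # These need action from Anthropic.
    approval_required|grant_required|storage_capacity_reached) echo contact_anthropic ;;
    # The change has to be made in the Claude Console.
    baa_confirmation_required) echo use_console ;;
    # Assumption: everything else is handled by reading the error's message.
    *) echo read_message ;;
  esac
}

next_step workspace_created_incomplete  # prints do_not_resend
```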

#### Example

```bash
curl https://api.anthropic.com/v1/organizations/workspaces \
    -H 'Content-Type: application/json' \
    -H 'anthropic-version: 2026-10-21' \
    -H 'anthropic-beta: efs-2026-10-01' \
    -H "Authorization: Bearer $ANTHROPIC_API_KEY" \
    -d '{
          "name": "Workspace Name",
          "display_color": "#6C5BB9",
          "external_key_id": "ekey_01SDCCSbTxrXDpWc1phhtcfK",
          "tags": {
            "env": "prod",
            "team": "platform"
          },
          "user_profile_id": "uprof_01SDCCSbTxrXDpWc1phhtcfK"
        }'
```

##### Response (200)

```json
{
  "id": "wrkspc_01AbCdEfGhJkLmNpQrStUvWx",
  "archived_at": "2024-11-01T23:59:27.427722Z",
  "compartment_id": "f8a7b6c5-4d3e-4f1a-8b9c-0d1e2f3a4b5c",
  "created_at": "2024-10-30T23:58:27.427722Z",
  "data_residency": {
    "allowed_inference_geos": "unrestricted",
    "default_inference_geo": "global",
    "workspace_geo": "us"
  },
  "display_color": "#6C5BB9",
  "external_key_id": "ekey_01SDCCSbTxrXDpWc1phhtcfK",
  "name": "Workspace Name",
  "tags": {
    "env": "prod",
    "team": "platform"
  },
  "type": "workspace",
  "user_profile_id": "uprof_01SDCCSbTxrXDpWc1phhtcfK",
  "inference_data_privacy": {
    "human_review": {
      "type": "disabled"
    },
    "safeguards_storage": {
      "type": "internal"
    },
    "transcripts_storage": {
      "type": "internal"
    }
  }
}
```
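
A request that sets `inference_data_privacy` might look like the following sketch, which sends both kinds of data to External Storage and disables human review. The function name is hypothetical. It assumes Anthropic has approved both External Storage and disabling human review for the organization, and that the credential belongs to a user or a service account.

```bash
# Hypothetical helper: creates a Workspace backed by External Storage.
# Arguments: Workspace name, safeguards External Storage ID, transcripts External Storage ID.
# Assumption: no argument contains characters that need JSON escaping.
create_workspace_with_storage() {
  # "-d @-" makes curl read the request body from standard input.
  curl https://api.anthropic.com/v1/organizations/workspaces \
      -H 'Content-Type: application/json' \
      -H 'anthropic-version: 2026-10-21' \
      -H 'anthropic-beta: efs-2026-10-01' \
      -H "Authorization: Bearer $ANTHROPIC_API_KEY" \
      -d @- <<EOF
{
  "name": "$1",
  "inference_data_privacy": {
    "human_review": {"type": "disabled"},
    "safeguards_storage": {"type": "external", "external_storage_id": "$2"},
    "transcripts_storage": {"type": "external", "external_storage_id": "$3"}
  }
}
EOF
}

# Usage, with your own storage IDs in hypothetical variables:
# create_workspace_with_storage "Workspace Name" "$SAFEGUARDS_STORAGE_ID" "$TRANSCRIPTS_STORAGE_ID"
```

The three settings are chosen together: external `safeguards_storage` with human review enabled returns `human_review_on_with_external_storage`, and disabled review without external `transcripts_storage` can return `transcripts_storage_required`.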

#### Example (Claude Platform on AWS)

```bash
curl https://aws-external-anthropic.$AWS_REGION.api.aws/v1/organizations/workspaces \
    -H 'Content-Type: application/json' \
    -H 'anthropic-version: 2026-10-21' \
    --aws-sigv4 "aws:amz:$AWS_REGION:aws-external-anthropic" \
    --user "$AWS_ACCESS_KEY_ID:$AWS_SECRET_ACCESS_KEY" \
    -H "x-amz-security-token: $AWS_SESSION_TOKEN" \
    -H "anthropic-workspace-id: $ANTHROPIC_AWS_WORKSPACE_ID" \
    -d '{
          "name": "Workspace Name",
          "display_color": "#6C5BB9",
          "external_key_id": "ekey_01SDCCSbTxrXDpWc1phhtcfK",
          "tags": {
            "env": "prod",
            "team": "platform"
          },
          "user_profile_id": "uprof_01SDCCSbTxrXDpWc1phhtcfK"
        }'
```
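
On Claude Platform on AWS, AWS storage is named by its bucket ARN rather than an `estrg_` ID. The sketch below builds that storage object from a region and a bucket name. The helper names and `example-bucket` are hypothetical, and the region-to-partition mapping is an assumption that covers only the standard, China, and GovCloud partitions.

```bash
# Hypothetical helper: prints the AWS partition for a region.
# Assumption: any region not matched here is in the standard "aws" partition.
partition_for_region() {
  case "$1" in
    cn-*) echo aws-cn ;;
    us-gov-*) echo aws-us-gov ;;
    *) echo aws ;;
  esac
}

# Hypothetical helper: prints an external storage object for an S3 bucket.
# Arguments: the bucket's region, the bucket name.
aws_storage_member() {
  printf '{"type": "external", "external_storage_id": "arn:%s:s3:::%s"}\n' \
    "$(partition_for_region "$1")" "$2"
}

aws_storage_member us-east-1 example-bucket
# prints {"type": "external", "external_storage_id": "arn:aws:s3:::example-bucket"}
```

Sending the `estrg_` ID of AWS storage on this platform returns `invalid_storage_arn`.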

#### Example (Google Cloud, Anthropic managed)

```bash
curl https://claude.googleapis.com/v1/projects/$ANTHROPIC_GOOGLE_CLOUD_PROJECT/locations/global/claudeOrganization/invoke/v1/organizations/workspaces \
    -H 'Content-Type: application/json' \
    -H 'anthropic-version: 2026-10-21' \
    -H "Authorization: Bearer $(gcloud auth application-default print-access-token)" \
    -d '{
          "name": "Workspace Name",
          "display_color": "#6C5BB9",
          "external_key_id": "ekey_01SDCCSbTxrXDpWc1phhtcfK",
          "tags": {
            "env": "prod",
            "team": "platform"
          },
          "user_profile_id": "uprof_01SDCCSbTxrXDpWc1phhtcfK"
        }'
```
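
The three examples share the path `/v1/organizations/workspaces` and differ in the base URL and authentication. A script that targets more than one platform could select the URL as in this sketch; the function name and the platform labels are hypothetical, and authentication is left to the caller.

```bash
# Hypothetical helper: prints the Workspaces URL for a platform label.
workspaces_url() {
  case "$1" in
    anthropic) base="https://api.anthropic.com" ;;
    # ":?" reports an error when the required variable is unset or empty.
    aws) base="https://aws-external-anthropic.${AWS_REGION:?}.api.aws" ;;
    google) base="https://claude.googleapis.com/v1/projects/${ANTHROPIC_GOOGLE_CLOUD_PROJECT:?}/locations/global/claudeOrganization/invoke" ;;
    *) echo "unknown platform: $1" >&2; return 1 ;;
  esac
  echo "$base/v1/organizations/workspaces"
}

workspaces_url anthropic  # prints https://api.anthropic.com/v1/organizations/workspaces
```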

### Get Workspace

**GET** `/v1/organizations/workspaces/{workspace_id}`

Retrieve a Workspace by its ID.

#### Path parameters

- `workspace_id: string`

  ID of the Workspace.

#### Headers

- `"anthropic-version": optional string`

  The version of the Claude API you want to use.

  Read more about versioning and our version history [here](https://platform.claude.com/docs/en/api/versioning?sdk=http).

- `"anthropic-beta": optional array of AnthropicBeta`

  Optional. Send `efs-2026-10-01` in this header to use this endpoint's beta features: additional parameters, accepted values and response fields.

  - `string`

  - `"computer-use-2024-10-22"`

  - `"computer-use-2025-01-24"`

  - `"output-128k-2025-02-19"`

  - `"mcp-client-2025-04-04"`

  - `"mcp-client-2025-11-20"`

  - `"dev-full-thinking-2025-05-14"`

  - `"interleaved-thinking-2025-05-14"`

  - `"code-execution-2025-05-22"`

  - `"context-1m-2025-08-07"`

  - `"context-management-2025-06-27"`

  - `"model-context-window-exceeded-2025-08-26"`

  - `"fast-mode-2026-02-01"`

  - `"output-300k-2026-03-24"`

  - `"user-profiles-2026-03-24"`

  - `"user-profiles-2026-08-18"`

  - `"user-profiles-2026-09-04"`

  - `"advisor-tool-2026-03-01"`

  - `"managed-agents-2026-04-01"`

  - `"dreaming-2026-04-21"`

  - `"thinking-token-count-2026-05-13"`

  - `"server-side-fallback-2026-06-01"`

  - `"server-side-fallback-2026-07-01"`

  - `"fallback-credit-2026-06-01"`

  - `"fallback-credit-2026-07-01"`

  - `"agent-memory-2026-07-22"`

  - `"mid-conversation-tool-changes-2026-07-01"`

  - `"compact-2026-01-12"`

  - `"computer-use-2025-11-24"`

  - `"mcp-tunnels-2026-06-22"`

  - `"structured-outputs-2025-11-13"`

  - `"task-budgets-2026-03-13"`

  - `"thinking-display-updates-2026-08-18"`

  - `"mid-conversation-output-config-2026-07-01"`

  - `"thinking-binding-controls-2026-08-01"`

  - `"mid-conversation-system-clear-at-2026-08-21"`

  - `"compact-2026-09-04"`

  - `"inline-tools-2026-09-15"`

  - `"mcp-client-2026-09-15"`

  - `"ce-plugins-2026-09-01"`

  - `"spend-limit-reads-2026-09-26"`

  - `"telemetry-destinations-2026-08-11"`

  - `"webhooks-2026-10-07"`

  - `"admin-user-sign-out-2026-10-08"`

  - `"message-threads-2026-08-12"`

  - `"analytics-usage-cost-2026-08-24"`

  - `"experimental-claude-tag-2026-10-21"`

  - `"admin-ip-allowlist-2026-10-22"`

  - `"ce-claude-code-managed-settings-2026-10-06"`

  - `"ce-connectors-2026-09-16"`

  - `"ce-project-tags-2026-10-09"`

  - `"efs-2026-10-01"`

  - `"google-managed-data-controls-2026-09-01"`

  - `"mcp-client-2026-11-21"`

  - `"platform-efs-attestation-2026-11-05"`

  - `"resumption-2026-10-08"`

  - `"thinking-display-titles-2026-12-01"`

  - `"user-profiles-billing-2026-10-01"`
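
Because `anthropic-beta` takes an array, several values can go in one request. A minimal sketch, assuming the values are sent as a single comma-separated header; `beta_header` is a hypothetical helper.

```bash
# Hypothetical helper: joins its arguments into one anthropic-beta header line.
# Assumption: multiple beta values are comma-separated.
beta_header() {
  # The subshell keeps the IFS change from leaking to the caller.
  (IFS=,; printf 'anthropic-beta: %s\n' "$*")
}

beta_header efs-2026-10-01 user-profiles-2026-09-04
# prints anthropic-beta: efs-2026-10-01,user-profiles-2026-09-04
```

Pass the result to curl with `-H "$(beta_header efs-2026-10-01)"`.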

#### Returns

- `BetaWorkspace object`

  - `type: "workspace"`

    Object type.

    For Workspaces, this is always `"workspace"`.

    default: workspace

  - `id: string`

    ID of the Workspace.

  - `archived_at: string or null`

    RFC 3339 datetime string indicating when the Workspace was archived, or `null` if the Workspace is not archived.

    format: date-time

  - `compartment_id: string`

    Identifier for this Workspace's encryption compartment. When you configure an
    AWS KMS customer-managed encryption key (CMEK) that isn't bound to a user
    profile, reference this value in your KMS key-policy condition so the key is
    scoped to this compartment. On GCP and Azure, Anthropic enforces the compartment
    binding automatically; you do not need to reference this value in your key
    configuration. See the CMEK integration guide for the required key
    configuration. Unless your organization is on Claude Platform on AWS, that
    configuration includes a separate value used during key validation. On Claude
    Platform on AWS, there is no separate validation value: your organization's own
    key is validated against this Workspace's own value when it is attached. If the
    key's policy uses the compartment condition, add this value to the policy before
    attaching the key.

  - `created_at: string`

    RFC 3339 datetime string indicating when the Workspace was created.

    format: date-time

  - `data_residency: BetaDataResidency`

    Data residency configuration.

    - `allowed_inference_geos: array of BetaAllowedInferenceGeo or "unrestricted"`

      Permitted inference geo values. `"unrestricted"` means all geos are allowed.

      - `Geos = array of BetaAllowedInferenceGeo`

        - `"global"`

        - `"us"`

      - `"unrestricted"`

    - `default_inference_geo: "global" or "us"`

      Default inference geo applied when requests omit the parameter.

      - `"global"`

      - `"us"`

    - `workspace_geo: "us"`

      Geographic region for Workspace data storage. Immutable after creation.

  - `display_color: string`

    Hex color code representing the Workspace in the Anthropic Console.

  - `external_key_id: string or null`

    ID of the customer-managed encryption key (CMEK) configuration to use for this
    Workspace. Setting this field requires CMEK to be enabled for your
    organization. When set, data stored for this Workspace is encrypted with the
    referenced key. Create key configurations with the External Keys API.

    On Claude Platform on AWS, the value for an AWS KMS key is the key's ARN, and your
    organization's own key must be a single-Region key in the same Region as the
    Workspace. If that key is outside the Workspace's AWS account, you can attach it
    only by updating an active Workspace. On that platform, the key is validated
    against this Workspace when it is attached, so a key-policy problem is reported
    as an error on this request.

    This field is write-once: after a key is attached to a Workspace, it cannot be
    detached or replaced. To rotate key material, rotate the underlying key in your
    cloud KMS; the `external_key_id` stays the same.

  - `name: string`

    Name of the Workspace.

  - `tags: map[string]`

    User-defined tags as string key-value pairs. Keys may not begin with `anthropic`.

  - `user_profile_id: string or null`

    ID of the user profile attached to the Workspace, or `null` if it has none. Every inference request through a Workspace that has a user profile must name that profile.

  - `inference_data_privacy: optional BetaInferenceDataPrivacy`

    Where the Workspace's retained inference data and transcript copies go, and whether Anthropic's human review applies. The API returns this object only if you send `efs-2026-10-01` in the `anthropic-beta` header. The object includes `safeguards_storage` even if your organization doesn't have External Storage enabled. Each of the object's other fields appears only if the corresponding feature is enabled.

    - `human_review: optional BetaAnthropicHumanReview`

      The Workspace's human review setting. Human review is off only while this is `disabled` and Anthropic's approval stands.

      - `type: "disabled" or "enabled"`

        - `"disabled"`

        - `"enabled"`

    - `safeguards_storage: optional BetaStorageMember`

      Where the data that Anthropic's safeguards systems retain for the Workspace goes. `external` sends it to the External Storage that `external_storage_id` names. `internal` means no External Storage: the data goes to Anthropic's storage or, on a cloud provider's platform, to that provider's storage. `none` means that the organization's zero data retention applies, even if External Storage is still attached. A recent change may not have taken effect yet.

      - `BetaInternalStorage object`

        No External Storage for this purpose.

        - `type: "internal"`

          default: internal

      - `BetaExternalStorageMember object`

        The organization's External Storage that `external_storage_id` names.

        - `type: "external"`

          default: external

        - `external_storage_id: string`

          The External Storage ID, which starts with `estrg_`. Through Claude Platform on AWS, storage whose `provider_config.type` is `aws` has its bucket ARN as its ID instead: `arn:<partition>:s3:::<bucket_name>`, where `<partition>` is the partition of the bucket's region.

      - `BetaNoStorage object`

        The organization's zero data retention applies. For `safeguards_storage` only.

        - `type: "none"`

          default: none

    - `transcripts_storage: optional BetaStorageMember`

      Where copies of the Workspace's transcripts and its cases (Anthropic's safety findings about those transcripts) go. `external` sends them to the External Storage that `external_storage_id` names. `internal` means no External Storage, so no copies are made. A recent change may not have taken effect yet.
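
The `data_residency` fields work together: `default_inference_geo` fills in when a request omits the geo, and `allowed_inference_geos` limits which values are permitted. This sketch models that reading of the two fields on the client side; `resolve_geo` is a hypothetical helper, not the server's logic.

```bash
# Hypothetical helper: prints the geo a request would use, or fails if it isn't permitted.
# Arguments: requested geo (empty if omitted), default_inference_geo,
# then either "unrestricted" or each value of allowed_inference_geos.
resolve_geo() {
  geo="${1:-$2}"  # fall back to the default when no geo was requested
  shift 2
  for allowed in "$@"; do
    if [ "$allowed" = unrestricted ] || [ "$allowed" = "$geo" ]; then
      echo "$geo"
      return 0
    fi
  done
  echo "geo not permitted: $geo" >&2
  return 1
}

resolve_geo "" global unrestricted  # prints global
```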

#### Example

```bash
curl https://api.anthropic.com/v1/organizations/workspaces/$WORKSPACE_ID \
    -H 'anthropic-version: 2026-10-21' \
    -H 'anthropic-beta: efs-2026-10-01' \
    -H "Authorization: Bearer $ANTHROPIC_API_KEY"
```

##### Response (200)

```json
{
  "id": "wrkspc_01AbCdEfGhJkLmNpQrStUvWx",
  "archived_at": "2024-11-01T23:59:27.427722Z",
  "compartment_id": "f8a7b6c5-4d3e-4f1a-8b9c-0d1e2f3a4b5c",
  "created_at": "2024-10-30T23:58:27.427722Z",
  "data_residency": {
    "allowed_inference_geos": "unrestricted",
    "default_inference_geo": "global",
    "workspace_geo": "us"
  },
  "display_color": "#6C5BB9",
  "external_key_id": "ekey_01SDCCSbTxrXDpWc1phhtcfK",
  "name": "Workspace Name",
  "tags": {
    "env": "prod",
    "team": "platform"
  },
  "type": "workspace",
  "user_profile_id": "uprof_01SDCCSbTxrXDpWc1phhtcfK",
  "inference_data_privacy": {
    "human_review": {
      "type": "disabled"
    },
    "safeguards_storage": {
      "type": "internal"
    },
    "transcripts_storage": {
      "type": "internal"
    }
  }
}
```
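
One use of this endpoint is reading `compartment_id` so it can be added to an AWS KMS key-policy condition. A minimal sketch follows; `get_compartment_id` is a hypothetical helper, and it extracts the value with `sed` on the assumption that no tag is also named `compartment_id`.

```bash
# Hypothetical helper: prints the compartment_id of the Workspace whose ID is $1.
get_compartment_id() {
  # -f suppresses the body on HTTP errors; -sS hides progress but keeps error messages.
  # Assumption: "compartment_id" appears only once in the response.
  curl -fsS "https://api.anthropic.com/v1/organizations/workspaces/$1" \
      -H 'anthropic-version: 2026-10-21' \
      -H "Authorization: Bearer $ANTHROPIC_API_KEY" |
    sed -n 's/.*"compartment_id"[[:space:]]*:[[:space:]]*"\([^"]*\)".*/\1/p'
}

# Usage:
# get_compartment_id "$WORKSPACE_ID"
```

See the CMEK integration guide for the key-policy condition that this value belongs in.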

#### Example (Claude Platform on AWS)

```bash
curl https://aws-external-anthropic.$AWS_REGION.api.aws/v1/organizations/workspaces/$WORKSPACE_ID \
    -H 'anthropic-version: 2026-10-21' \
    --aws-sigv4 "aws:amz:$AWS_REGION:aws-external-anthropic" \
    --user "$AWS_ACCESS_KEY_ID:$AWS_SECRET_ACCESS_KEY" \
    -H "x-amz-security-token: $AWS_SESSION_TOKEN" \
    -H "anthropic-workspace-id: $ANTHROPIC_AWS_WORKSPACE_ID"
```

#### Example (Google Cloud, Anthropic managed)

```bash
curl https://claude.googleapis.com/v1/projects/$ANTHROPIC_GOOGLE_CLOUD_PROJECT/locations/global/claudeOrganization/invoke/v1/organizations/workspaces/$WORKSPACE_ID \
    -H 'anthropic-version: 2026-10-21' \
    -H "Authorization: Bearer $(gcloud auth application-default print-access-token)"
```

### Update Workspace

**POST** `/v1/organizations/workspaces/{workspace_id}`

Update the settings of an existing Workspace.
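
Omitted members of `inference_data_privacy` are left unchanged, so an update can name only the setting it changes. The sketch below points `transcripts_storage` at External Storage and leaves `human_review` and `safeguards_storage` alone. The function name is hypothetical, and it assumes the credential belongs to a user or a service account and that the storage is approved for the Workspace.

```bash
# Hypothetical helper: changes only transcripts_storage on a Workspace.
# Arguments: Workspace ID, External Storage ID.
# Assumption: the storage ID needs no JSON escaping.
set_transcripts_storage() {
  # "-d" makes curl send a POST; "@-" reads the body from standard input.
  curl "https://api.anthropic.com/v1/organizations/workspaces/$1" \
      -H 'Content-Type: application/json' \
      -H 'anthropic-version: 2026-10-21' \
      -H 'anthropic-beta: efs-2026-10-01' \
      -H "Authorization: Bearer $ANTHROPIC_API_KEY" \
      -d @- <<EOF
{
  "inference_data_privacy": {
    "transcripts_storage": {"type": "external", "external_storage_id": "$2"}
  }
}
EOF
}

# Usage, with your own storage ID in a hypothetical variable:
# set_transcripts_storage "$WORKSPACE_ID" "$EXTERNAL_STORAGE_ID"
```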

#### Path parameters

- `workspace_id: string`

  ID of the Workspace.

#### Headers

- `"anthropic-version": optional string`

  The version of the Claude API you want to use.

  Read more about versioning and our version history [here](https://platform.claude.com/docs/en/api/versioning?sdk=http).

- `"anthropic-beta": optional array of AnthropicBeta`

  Optional. Send `efs-2026-10-01` in this header to use this endpoint's beta features: additional parameters, accepted values and response fields.

  - `string`

  - `"computer-use-2024-10-22"`

  - `"computer-use-2025-01-24"`

  - `"output-128k-2025-02-19"`

  - `"mcp-client-2025-04-04"`

  - `"mcp-client-2025-11-20"`

  - `"dev-full-thinking-2025-05-14"`

  - `"interleaved-thinking-2025-05-14"`

  - `"code-execution-2025-05-22"`

  - `"context-1m-2025-08-07"`

  - `"context-management-2025-06-27"`

  - `"model-context-window-exceeded-2025-08-26"`

  - `"fast-mode-2026-02-01"`

  - `"output-300k-2026-03-24"`

  - `"user-profiles-2026-03-24"`

  - `"user-profiles-2026-08-18"`

  - `"user-profiles-2026-09-04"`

  - `"advisor-tool-2026-03-01"`

  - `"managed-agents-2026-04-01"`

  - `"dreaming-2026-04-21"`

  - `"thinking-token-count-2026-05-13"`

  - `"server-side-fallback-2026-06-01"`

  - `"server-side-fallback-2026-07-01"`

  - `"fallback-credit-2026-06-01"`

  - `"fallback-credit-2026-07-01"`

  - `"agent-memory-2026-07-22"`

  - `"mid-conversation-tool-changes-2026-07-01"`

  - `"compact-2026-01-12"`

  - `"computer-use-2025-11-24"`

  - `"mcp-tunnels-2026-06-22"`

  - `"structured-outputs-2025-11-13"`

  - `"task-budgets-2026-03-13"`

  - `"thinking-display-updates-2026-08-18"`

  - `"mid-conversation-output-config-2026-07-01"`

  - `"thinking-binding-controls-2026-08-01"`

  - `"mid-conversation-system-clear-at-2026-08-21"`

  - `"compact-2026-09-04"`

  - `"inline-tools-2026-09-15"`

  - `"mcp-client-2026-09-15"`

  - `"ce-plugins-2026-09-01"`

  - `"spend-limit-reads-2026-09-26"`

  - `"telemetry-destinations-2026-08-11"`

  - `"webhooks-2026-10-07"`

  - `"admin-user-sign-out-2026-10-08"`

  - `"message-threads-2026-08-12"`

  - `"analytics-usage-cost-2026-08-24"`

  - `"experimental-claude-tag-2026-10-21"`

  - `"admin-ip-allowlist-2026-10-22"`

  - `"ce-claude-code-managed-settings-2026-10-06"`

  - `"ce-connectors-2026-09-16"`

  - `"ce-project-tags-2026-10-09"`

  - `"efs-2026-10-01"`

  - `"google-managed-data-controls-2026-09-01"`

  - `"mcp-client-2026-11-21"`

  - `"platform-efs-attestation-2026-11-05"`

  - `"resumption-2026-10-08"`

  - `"thinking-display-titles-2026-12-01"`

  - `"user-profiles-billing-2026-10-01"`

#### Body parameters

- `data_residency: optional BetaDataResidencyUpdateConfig or null`

  Data residency configuration for the Workspace.

  - `allowed_inference_geos: optional array of BetaAllowedInferenceGeo or "unrestricted" or null`

    Permitted inference geo values. Use `"unrestricted"` to allow all geos, or pass a list of specific geos.

    - `Geos = array of BetaAllowedInferenceGeo`

      - `"global"`

      - `"us"`

    - `"unrestricted"`

  - `default_inference_geo: optional "global" or "us" or null`

    Default inference geo applied when requests omit the parameter. Must be a member of `allowed_inference_geos` unless `allowed_inference_geos` is `"unrestricted"`.

    - `"global"`

    - `"us"`

- `display_color: optional string`

  Hex color code representing the Workspace in the Anthropic Console.

  maxLength: 7, pattern: ^#[0-9A-Fa-f]{6}$

- `external_key_id: optional string`

  ID of the customer-managed encryption key (CMEK) configuration to use for this
  Workspace. Setting this field requires CMEK to be enabled for your
  organization. When set, data stored for this Workspace is encrypted with the
  referenced key. Create key configurations with the External Keys API.

  On Claude Platform on AWS, the value for an AWS KMS key is the key's ARN, and your
  organization's own key must be a single-Region key in the same Region as the
  Workspace. If that key is outside the Workspace's AWS account, you can attach it
  only by updating an active Workspace. On that platform, the key is validated
  against this Workspace when it is attached, so a key-policy problem is reported
  as an error on this request.

  This field is write-once: after a key is attached to a Workspace, it cannot be
  detached or replaced. To rotate key material, rotate the underlying key in your
  cloud KMS; the `external_key_id` stays the same.

- `inference_data_privacy: optional BetaInferenceDataPrivacyUpdateParam`

  Changes to where the Workspace's retained inference data and transcript copies go, and to whether Anthropic's human review applies. Requires `efs-2026-10-01` in the `anthropic-beta` header. An omitted member is left unchanged. Cannot be null. To set this field, use an OAuth token or an API key that belongs to a user or a service account. An Admin API key can only set `safeguards_storage` to `none`, and only if the organization is on zero data retention and the change doesn't detach storage.

  - `human_review: optional BetaAnthropicHumanReviewParam`

    Whether Anthropic's human review applies to the Workspace from now on. `disabled` needs Anthropic's approval. When omitted, unchanged. Cannot be null.

    - `type: "disabled" or "enabled"`

      - `"disabled"`

      - `"enabled"`

  - `safeguards_storage: optional BetaStorageMemberParam`

    Where the data that Anthropic's safeguards systems retain for the Workspace goes once the change takes effect. `external` sends it to the External Storage that `external_storage_id` names. `internal` means no External Storage: the data goes to Anthropic's storage or, on a cloud provider's platform, to that provider's storage. Organizations with zero data retention must use the Console to change to `internal`. For these organizations, `none` turns retention off and detaches this field's External Storage, while changing to `external` turns retention on. If an existing Workspace can't change to `external`, create a new one with that storage. When omitted, unchanged. Cannot be null.

    - `BetaInternalStorageParam object`

      No External Storage for this purpose.

      - `type: "internal"`

    - `BetaExternalStorageMemberParam object`

      The organization's External Storage that `external_storage_id` names.

      - `type: "external"`

      - `external_storage_id: string`

        The External Storage ID, which starts with `estrg_`. On Claude Platform on AWS, storage whose `provider_config.type` is `aws` uses its bucket ARN as its ID instead: `arn:<partition>:s3:::<bucket_name>`, where `<partition>` is the partition of the bucket's region.

    - `BetaNoStorageParam object`

      The organization's zero data retention applies. For `safeguards_storage` only.

      - `type: "none"`

  - `transcripts_storage: optional BetaStorageMemberParam`

    Where copies of the Workspace's transcripts and its cases (Anthropic's safety findings about those transcripts) go once the change takes effect. `external` sends them to the External Storage that `external_storage_id` names. `internal` means no External Storage, so no more copies are made. When omitted, unchanged. Cannot be null.

- `name: optional string`

  Name of the Workspace.

  minLength: 1, maxLength: 255

- `tags: optional map[string] or null`

  User-defined tags as string key-value pairs. Keys may not begin with `anthropic`.

- `user_profile_id: optional string`

  ID of a user profile to attach to the Workspace. Every inference request through the Workspace must then name this user profile; the API rejects a request that names none or a different one. Once set, it can't be replaced or removed (sending the same ID again changes nothing), and the user profile can't be deleted until every Workspace that has it is archived. It can't be set on a Workspace whose External Key isn't bound to this user profile. The default Workspace can't have a user profile.
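The members of `inference_data_privacy` constrain one another: `human_review_on_with_external_storage` and `transcripts_storage_required` reject some combinations. A minimal sketch of one update that sets all three members together, assuming Anthropic has approved disabling human review, both External Storage IDs already exist, and `ANTHROPIC_API_KEY` belongs to a user or a service account rather than being an Admin API key. The helper names `privacy_body` and `update_privacy` are hypothetical.

```bash
# Hypothetical helper: prints the request body.
# $1 = storage ID for safeguards data, $2 = storage ID for transcript copies.
# Assumption: the IDs contain no characters that need JSON escaping.
privacy_body() {
  cat <<EOF
{
  "inference_data_privacy": {
    "human_review": {"type": "disabled"},
    "safeguards_storage": {"type": "external", "external_storage_id": "$1"},
    "transcripts_storage": {"type": "external", "external_storage_id": "$2"}
  }
}
EOF
}

# Hypothetical helper: sends the update with the required beta header.
# $1 = Workspace ID, $2 and $3 = the two storage IDs.
update_privacy() {
  curl "https://api.anthropic.com/v1/organizations/workspaces/$1" \
      -H 'Content-Type: application/json' \
      -H 'anthropic-version: 2026-10-21' \
      -H 'anthropic-beta: efs-2026-10-01' \
      -H "Authorization: Bearer $ANTHROPIC_API_KEY" \
      -d "$(privacy_body "$2" "$3")"
}
```

Omitted members stay unchanged, so a later request can send only the member it needs to change.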

#### Returns

- `BetaWorkspace object`

  - `type: "workspace"`

    Object type.

    For Workspaces, this is always `"workspace"`.

    default: workspace

  - `id: string`

    ID of the Workspace.

  - `archived_at: string or null`

    RFC 3339 datetime string indicating when the Workspace was archived, or `null` if the Workspace is not archived.

    format: date-time

  - `compartment_id: string`

    Identifier for this Workspace's encryption compartment. When you configure an
    AWS KMS customer-managed encryption key (CMEK) that isn't bound to a user
    profile, reference this value in your KMS key-policy condition so the key is
    scoped to this compartment. On GCP and Azure, Anthropic enforces the compartment
    binding automatically; you do not need to reference this value in your key
    configuration.

    See the CMEK integration guide for the required key configuration. Unless your
    organization is on Claude Platform on AWS, that configuration includes a
    separate value used during key validation. On Claude Platform on AWS there is
    no separate validation value: your organization's own key is validated against
    this Workspace's own value when the key is attached. If the key policy uses the
    compartment condition, add this value to the policy before attaching the key.

  - `created_at: string`

    RFC 3339 datetime string indicating when the Workspace was created.

    format: date-time

  - `data_residency: BetaDataResidency`

    Data residency configuration.

    - `allowed_inference_geos: array of BetaAllowedInferenceGeo or "unrestricted"`

      Permitted inference geo values. `"unrestricted"` means all geos are allowed.

      - `Geos = array of BetaAllowedInferenceGeo`

        - `"global"`

        - `"us"`

      - `"unrestricted"`

    - `default_inference_geo: "global" or "us"`

      Default inference geo applied when requests omit the parameter.

      - `"global"`

      - `"us"`

    - `workspace_geo: "us"`

      Geographic region for workspace data storage. Immutable after creation.

  - `display_color: string`

    Hex color code representing the Workspace in the Anthropic Console.

  - `external_key_id: string or null`

    ID of the customer-managed encryption key (CMEK) configuration to use for this
    Workspace. Setting this field requires CMEK to be enabled for your
    organization. When set, data stored for this Workspace is encrypted with the
    referenced key. Create key configurations with the External Keys API.

    On Claude Platform on AWS, the value for an AWS KMS key is the key's ARN, and
    your organization's own key must be a single-Region key in the same Region as
    the Workspace. If that key is outside the Workspace's AWS account, it can be
    attached only by updating an active Workspace. On that platform, the key is
    validated against this Workspace when it is attached, so a key-policy problem
    is reported as an error on the request that attaches it.

    This field is write-once: after a key is attached to a Workspace, it cannot be
    detached or replaced. To rotate key material, rotate the underlying key in your
    cloud KMS; the `external_key_id` stays the same.

  - `name: string`

    Name of the Workspace.

  - `tags: map[string]`

    User-defined tags as string key-value pairs. Keys may not begin with `anthropic`.

  - `user_profile_id: string or null`

    ID of the user profile attached to the Workspace, or `null` if it has none. Every inference request through a Workspace that has a user profile must name that profile.

  - `inference_data_privacy: optional BetaInferenceDataPrivacy`

    Where the Workspace's retained inference data and transcript copies go, and whether Anthropic's human review applies. The API returns this object only if you send `efs-2026-10-01` in the `anthropic-beta` header. The object includes `safeguards_storage` even if your organization doesn't have External Storage enabled. Each of the object's other fields appears only if the corresponding feature is enabled.

    - `human_review: optional BetaAnthropicHumanReview`

      The Workspace's human review setting. Human review is off only while this is `disabled` and Anthropic's approval stands.

      - `type: "disabled" or "enabled"`

        - `"disabled"`

        - `"enabled"`

    - `safeguards_storage: optional BetaStorageMember`

      Where the data that Anthropic's safeguards systems retain for the Workspace goes. `external` sends it to the External Storage that `external_storage_id` names. `internal` means no External Storage: the data goes to Anthropic's storage or, on a cloud provider's platform, to that provider's storage. `none` means that the organization's zero data retention applies, even if External Storage is still attached. A recent change may not have taken effect yet.

      - `BetaInternalStorage object`

        No External Storage for this purpose.

        - `type: "internal"`

          default: internal

      - `BetaExternalStorageMember object`

        The organization's External Storage that `external_storage_id` names.

        - `type: "external"`

          default: external

        - `external_storage_id: string`

          The External Storage ID, which starts with `estrg_`. On Claude Platform on AWS, storage whose `provider_config.type` is `aws` uses its bucket ARN as its ID instead: `arn:<partition>:s3:::<bucket_name>`, where `<partition>` is the partition of the bucket's region.

      - `BetaNoStorage object`

        The organization's zero data retention applies. For `safeguards_storage` only.

        - `type: "none"`

          default: none

    - `transcripts_storage: optional BetaStorageMember`

      Where copies of the Workspace's transcripts and its cases (Anthropic's safety findings about those transcripts) go. `external` sends them to the External Storage that `external_storage_id` names. `internal` means no External Storage, so no copies are made. A recent change may not have taken effect yet.
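Because `inference_data_privacy` and its members are optional, a client should expect any of them to be absent and should branch on each storage member's `type`. A minimal sketch, assuming `jq` is installed; the helper name `summarize_privacy` and the text it prints are hypothetical.

```bash
# Hypothetical helper: reads a Workspace object on stdin and prints its privacy settings.
# Assumption: jq is available.
summarize_privacy() {
  jq -r '
    # Only the external variant carries external_storage_id.
    def storage:
      if . == null then "not returned"
      elif .type == "external" then "external (\(.external_storage_id))"
      else .type
      end;
    .inference_data_privacy as $p
    | if $p == null then "inference_data_privacy not returned"
      else
        "human_review: \($p.human_review.type // "not returned")",
        "safeguards_storage: \($p.safeguards_storage | storage)",
        "transcripts_storage: \($p.transcripts_storage | storage)"
      end'
}
```

If the whole object is missing, check that the request sent `efs-2026-10-01` in the `anthropic-beta` header.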

#### Errors

Any method can also return the general [HTTP errors](https://platform.claude.com/docs/en/api/errors?sdk=http).

Each code below is the value of `error.details.error_code` in the response body.

- `access_transparency_required` (HTTP status 400)

  The request requires Access Transparency, which is off, and the request can't turn it on. The error's `message` says what to do next.

- `approval_required` (HTTP status 400)

  Turning human review off needs Anthropic's approval for the organization, and the organization doesn't have it. Contact Anthropic support to request approval.

- `baa_confirmation_required` (HTTP status 400)

  The organization has a Business Associate Agreement (BAA), which does not cover Enterprise Frontier Safeguards, so the request changed nothing. Make the change in the Claude Console and confirm that no protected health information (PHI) will be sent to the Workspace.

- `external_key_validation_failed` (HTTP status 400)

  The External Key failed Anthropic's validation, so the request was refused. The error's `message` gives the reason, if there is one.

- `external_key_validation_timed_out` (HTTP status 400)

  Anthropic's validation of the External Key did not finish in time, so the request was refused. Wait a moment, then send the request again.

- `external_storage_not_available` (HTTP status 400)

  External Storage isn't available for this Workspace, so only `internal` storage is accepted. The error's `message` says why.

- `grant_required` (HTTP status 400)

  Anthropic has not approved External Storage for the organization, for the Workspace or, for storage bound to a user profile, for that user profile. Contact your Anthropic account team.

- `human_review_not_available` (HTTP status 400)

  Human review can't be set as requested on this Workspace, so the request changed nothing. The error's `message` says what to do instead.

- `human_review_on_with_external_storage` (HTTP status 400)

  The request would leave the Workspace with `inference_data_privacy.safeguards_storage` set to External Storage and `inference_data_privacy.human_review` enabled. Anthropic doesn't offer human review of data in a customer's own storage. Set `human_review` to `disabled`, or `safeguards_storage` to `internal`.

- `invalid_storage_arn` (HTTP status 400)

  On Claude Platform on AWS, the External Storage ID in the request is neither a bucket ARN nor an `estrg_` ID, or is the `estrg_` ID of AWS storage. Name AWS storage by its bucket ARN, `arn:<partition>:s3:::<bucket_name>`, which responses return as its `id`.

- `key_profile_mismatch` (HTTP status 400)

  After this request, the External Key and the Workspace would not have the same user profile. A key and its Workspace must have the same user profile, or both must have none.

- `organization_not_eligible` (HTTP status 400)

  The feature isn't offered to this organization. The error's `message` names the kind of organization or, when it names none, says to contact your Anthropic account team.

- `storage_attach_limit_reached` (HTTP status 400)

  The Workspace has reached its limit of 100 different External Storage resources attached over its lifetime. Detached storage counts toward the limit until it is deleted.

- `storage_capacity_reached` (HTTP status 400)

  Anthropic has no room for this External Storage at the moment. Contact your Anthropic account team.

- `storage_not_attachable` (HTTP status 400)

  This External Storage can't be attached to the setting named in `field`. The error's `message` says why.

- `storage_profile_mismatch` (HTTP status 400)

  The Workspace's storage and its user profile don't match: the Workspace and its storage must have the same user profile, or both must have none.

- `storage_profile_still_required` (HTTP status 400)

  This storage is bound to a user profile that differs from the one on storage the Workspace has attached, or on active or draining storage it once had for safeguards data. Detaching storage the Workspace uses only for transcripts clears this error. Detaching safeguards storage doesn't, so use a new Workspace instead.

- `storage_verification_failed` (HTTP status 400)

  The External Storage failed verification, so the request changed nothing. `failed_checks` lists what to fix.

- `transcripts_storage_required` (HTTP status 400)

  The request would leave the Workspace with `inference_data_privacy.human_review` disabled and `inference_data_privacy.transcripts_storage` not set to External Storage. With human review disabled, the organization reviews its own flagged requests, and for this Workspace it can receive them only in that storage.

- `user_profile_cleared` (HTTP status 400)

  An earlier delete of a user profile removed it from the Workspace, and a user profile can't be attached to that Workspace again. Create a new Workspace for the user profile.

- `user_profile_not_found` (HTTP status 400)

  The request depends on a user profile that does not exist in the organization or is no longer active. The request either names this user profile by ID, or names a resource, such as an External Key, that is bound to it.

- `workspace_policy_violation` (HTTP status 400)

  The request breaks the organization's Workspace Policy. The error's `message` says which rule it broke; an organization admin can see and change the policy in the Console.

- `sandbox_egress_restricted` (HTTP status 403)

  The request came from a Claude sandbox with restricted network access, and such a sandbox is not allowed to make this request. Send it from outside the sandbox, or from a sandbox with unrestricted network access.

- `external_key_changed` (HTTP status 409)

  The External Key changed while the request was validating it. Send the request again.

- `storage_changed_concurrently` (HTTP status 409)

  Another request changed this storage setting while this one was running, so this request did not change it. Read the Workspace and send the request again if you still want the change.

- `workspace_changed_concurrently` (HTTP status 409)

  Another request changed the Workspace, so this request did not change the setting named in `field`. The error's `message` says which of this request's other changes are in place. Read the Workspace and send the request again if you still want the change.

- `authorization_check_unavailable` (HTTP status 503)

  One of the organization's approvals from Anthropic was temporarily unreadable, so nothing was done. Retry the request, waiting for the `Retry-After` delay first if the response gives one.

- `change_outcome_unknown` (HTTP status 503)

  Some of the request's changes may have been saved and others not. Send the same request again to finish it; changes already saved aren't repeated.
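The descriptions above suggest a few distinct recovery paths. A minimal sketch of one way to group them, assuming `jq` is installed. The helpers `error_code` and `next_action`, and the action labels they print, are hypothetical and cover only some of the codes.

```bash
# Hypothetical helper: extracts error.details.error_code from a response body on stdin.
# Prints nothing when the body has no such field. Assumption: jq is available.
error_code() {
  jq -r '.error.details.error_code // empty'
}

# Hypothetical helper: maps an error code to a recovery label.
next_action() {
  case "$1" in
    external_key_validation_timed_out | authorization_check_unavailable)
      echo wait_then_resend ;;     # transient: pause, then retry
    external_key_changed | change_outcome_unknown)
      echo resend ;;               # send the same request again
    storage_changed_concurrently | workspace_changed_concurrently)
      echo reread_then_decide ;;   # another request changed the Workspace
    approval_required | grant_required | storage_capacity_reached)
      echo contact_anthropic ;;    # retrying alone will not help
    *)
      echo inspect_error ;;        # follow the description for that code
  esac
}

next_action change_outcome_unknown  # prints "resend"
```

Branching on the code rather than the HTTP status matters here: `external_key_validation_timed_out` is a 400 but is still worth retrying.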

#### Example

```bash
curl https://api.anthropic.com/v1/organizations/workspaces/$WORKSPACE_ID \
    -H 'Content-Type: application/json' \
    -H 'anthropic-version: 2026-10-21' \
    -H 'anthropic-beta: efs-2026-10-01' \
    -H "Authorization: Bearer $ANTHROPIC_API_KEY" \
    -d '{
          "display_color": "#6C5BB9",
          "external_key_id": "ekey_01SDCCSbTxrXDpWc1phhtcfK",
          "name": "Workspace Name",
          "tags": {
            "env": "prod",
            "team": "platform"
          },
          "user_profile_id": "uprof_01SDCCSbTxrXDpWc1phhtcfK"
        }'
```

##### Response (200)

```json
{
  "id": "wrkspc_01AbCdEfGhJkLmNpQrStUvWx",
  "archived_at": "2024-11-01T23:59:27.427722Z",
  "compartment_id": "f8a7b6c5-4d3e-4f1a-8b9c-0d1e2f3a4b5c",
  "created_at": "2024-10-30T23:58:27.427722Z",
  "data_residency": {
    "allowed_inference_geos": "unrestricted",
    "default_inference_geo": "global",
    "workspace_geo": "us"
  },
  "display_color": "#6C5BB9",
  "external_key_id": "ekey_01SDCCSbTxrXDpWc1phhtcfK",
  "name": "Workspace Name",
  "tags": {
    "env": "prod",
    "team": "platform"
  },
  "type": "workspace",
  "user_profile_id": "uprof_01SDCCSbTxrXDpWc1phhtcfK",
  "inference_data_privacy": {
    "human_review": {
      "type": "disabled"
    },
    "safeguards_storage": {
      "type": "internal"
    },
    "transcripts_storage": {
      "type": "internal"
    }
  }
}
```

#### Example (Claude Platform on AWS)

```bash
curl https://aws-external-anthropic.$AWS_REGION.api.aws/v1/organizations/workspaces/$WORKSPACE_ID \
    -H 'Content-Type: application/json' \
    -H 'anthropic-version: 2026-10-21' \
    --aws-sigv4 "aws:amz:$AWS_REGION:aws-external-anthropic" \
    --user "$AWS_ACCESS_KEY_ID:$AWS_SECRET_ACCESS_KEY" \
    -H "x-amz-security-token: $AWS_SESSION_TOKEN" \
    -H "anthropic-workspace-id: $ANTHROPIC_AWS_WORKSPACE_ID" \
    -d '{
          "display_color": "#6C5BB9",
          "external_key_id": "ekey_01SDCCSbTxrXDpWc1phhtcfK",
          "name": "Workspace Name",
          "tags": {
            "env": "prod",
            "team": "platform"
          },
          "user_profile_id": "uprof_01SDCCSbTxrXDpWc1phhtcfK"
        }'
```
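On this platform, AWS storage is named by its bucket ARN, and passing its `estrg_` ID returns `invalid_storage_arn`. A minimal sketch of attaching a bucket for transcript copies, assuming the bucket is already registered as External Storage and the signing AWS identity is allowed to set `inference_data_privacy`. The helper names `bucket_arn` and `attach_transcripts_bucket` are hypothetical.

```bash
# Hypothetical helper: $1 = partition of the bucket's region (for example, aws), $2 = bucket name.
bucket_arn() {
  printf 'arn:%s:s3:::%s' "$1" "$2"
}

# Hypothetical helper: points transcripts_storage at the bucket.
# Assumption: the bucket is already registered as External Storage.
attach_transcripts_bucket() {
  arn=$(bucket_arn "$1" "$2")
  curl "https://aws-external-anthropic.$AWS_REGION.api.aws/v1/organizations/workspaces/$WORKSPACE_ID" \
      -H 'Content-Type: application/json' \
      -H 'anthropic-version: 2026-10-21' \
      -H 'anthropic-beta: efs-2026-10-01' \
      --aws-sigv4 "aws:amz:$AWS_REGION:aws-external-anthropic" \
      --user "$AWS_ACCESS_KEY_ID:$AWS_SECRET_ACCESS_KEY" \
      -H "x-amz-security-token: $AWS_SESSION_TOKEN" \
      -H "anthropic-workspace-id: $ANTHROPIC_AWS_WORKSPACE_ID" \
      -d "{\"inference_data_privacy\": {\"transcripts_storage\": {\"type\": \"external\", \"external_storage_id\": \"$arn\"}}}"
}
```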

#### Example (Google Cloud, Anthropic managed)

```bash
curl https://claude.googleapis.com/v1/projects/$ANTHROPIC_GOOGLE_CLOUD_PROJECT/locations/global/claudeOrganization/invoke/v1/organizations/workspaces/$WORKSPACE_ID \
    -H 'Content-Type: application/json' \
    -H 'anthropic-version: 2026-10-21' \
    -H "Authorization: Bearer $(gcloud auth application-default print-access-token)" \
    -d '{
          "display_color": "#6C5BB9",
          "external_key_id": "ekey_01SDCCSbTxrXDpWc1phhtcfK",
          "name": "Workspace Name",
          "tags": {
            "env": "prod",
            "team": "platform"
          },
          "user_profile_id": "uprof_01SDCCSbTxrXDpWc1phhtcfK"
        }'
```

### Archive Workspace

**POST** `/v1/organizations/workspaces/{workspace_id}/archive`

Archive a Workspace.

#### Path parameters

- `workspace_id: string`

  ID of the Workspace to archive.

#### Headers

- `"anthropic-version": optional string`

  The version of the Claude API you want to use.

  Read more about versioning and our version history [here](https://platform.claude.com/docs/en/api/versioning?sdk=http).

- `"anthropic-beta": optional array of AnthropicBeta`

  Optional. Send `efs-2026-10-01` in this header to use this endpoint's beta features: additional parameters, accepted values and response fields.

  - `string`

  - `"computer-use-2024-10-22"`

  - `"computer-use-2025-01-24"`

  - `"output-128k-2025-02-19"`

  - `"mcp-client-2025-04-04"`

  - `"mcp-client-2025-11-20"`

  - `"dev-full-thinking-2025-05-14"`

  - `"interleaved-thinking-2025-05-14"`

  - `"code-execution-2025-05-22"`

  - `"context-1m-2025-08-07"`

  - `"context-management-2025-06-27"`

  - `"model-context-window-exceeded-2025-08-26"`

  - `"fast-mode-2026-02-01"`

  - `"output-300k-2026-03-24"`

  - `"user-profiles-2026-03-24"`

  - `"user-profiles-2026-08-18"`

  - `"user-profiles-2026-09-04"`

  - `"advisor-tool-2026-03-01"`

  - `"managed-agents-2026-04-01"`

  - `"dreaming-2026-04-21"`

  - `"thinking-token-count-2026-05-13"`

  - `"server-side-fallback-2026-06-01"`

  - `"server-side-fallback-2026-07-01"`

  - `"fallback-credit-2026-06-01"`

  - `"fallback-credit-2026-07-01"`

  - `"agent-memory-2026-07-22"`

  - `"mid-conversation-tool-changes-2026-07-01"`

  - `"compact-2026-01-12"`

  - `"computer-use-2025-11-24"`

  - `"mcp-tunnels-2026-06-22"`

  - `"structured-outputs-2025-11-13"`

  - `"task-budgets-2026-03-13"`

  - `"thinking-display-updates-2026-08-18"`

  - `"mid-conversation-output-config-2026-07-01"`

  - `"thinking-binding-controls-2026-08-01"`

  - `"mid-conversation-system-clear-at-2026-08-21"`

  - `"compact-2026-09-04"`

  - `"inline-tools-2026-09-15"`

  - `"mcp-client-2026-09-15"`

  - `"ce-plugins-2026-09-01"`

  - `"spend-limit-reads-2026-09-26"`

  - `"telemetry-destinations-2026-08-11"`

  - `"webhooks-2026-10-07"`

  - `"admin-user-sign-out-2026-10-08"`

  - `"message-threads-2026-08-12"`

  - `"analytics-usage-cost-2026-08-24"`

  - `"experimental-claude-tag-2026-10-21"`

  - `"admin-ip-allowlist-2026-10-22"`

  - `"ce-claude-code-managed-settings-2026-10-06"`

  - `"ce-connectors-2026-09-16"`

  - `"ce-project-tags-2026-10-09"`

  - `"efs-2026-10-01"`

  - `"google-managed-data-controls-2026-09-01"`

  - `"mcp-client-2026-11-21"`

  - `"platform-efs-attestation-2026-11-05"`

  - `"resumption-2026-10-08"`

  - `"thinking-display-titles-2026-12-01"`

  - `"user-profiles-billing-2026-10-01"`

#### Returns

- `BetaWorkspace object`

  - `type: "workspace"`

    Object type.

    For Workspaces, this is always `"workspace"`.

    default: workspace

  - `id: string`

    ID of the Workspace.

  - `archived_at: string or null`

    RFC 3339 datetime string indicating when the Workspace was archived, or `null` if the Workspace is not archived.

    format: date-time

  - `compartment_id: string`

    Identifier for this Workspace's encryption compartment. When you configure an
    AWS KMS customer-managed encryption key (CMEK) that isn't bound to a user
    profile, reference this value in your KMS key-policy condition so the key is
    scoped to this compartment. On GCP and Azure, Anthropic enforces the compartment
    binding automatically; you do not need to reference this value in your key
    configuration.

    See the CMEK integration guide for the required key configuration. Unless your
    organization is on Claude Platform on AWS, that configuration includes a
    separate value used during key validation. On Claude Platform on AWS there is
    no separate validation value: your organization's own key is validated against
    this Workspace's own value when the key is attached. If the key policy uses the
    compartment condition, add this value to the policy before attaching the key.

  - `created_at: string`

    RFC 3339 datetime string indicating when the Workspace was created.

    format: date-time

  - `data_residency: BetaDataResidency`

    Data residency configuration.

    - `allowed_inference_geos: array of BetaAllowedInferenceGeo or "unrestricted"`

      Permitted inference geo values. `"unrestricted"` means all geos are allowed.

      - `Geos = array of BetaAllowedInferenceGeo`

        - `"global"`

        - `"us"`

      - `"unrestricted"`

    - `default_inference_geo: "global" or "us"`

      Default inference geo applied when requests omit the parameter.

      - `"global"`

      - `"us"`

    - `workspace_geo: "us"`

      Geographic region for workspace data storage. Immutable after creation.

  - `display_color: string`

    Hex color code representing the Workspace in the Anthropic Console.

  - `external_key_id: string or null`

    ID of the customer-managed encryption key (CMEK) configuration to use for this
    Workspace. Setting this field requires CMEK to be enabled for your
    organization. When set, data stored for this Workspace is encrypted with the
    referenced key. Create key configurations with the External Keys API.

    On Claude Platform on AWS, the value for an AWS KMS key is the key's ARN, and
    your organization's own key must be a single-Region key in the same Region as
    the Workspace. If that key is outside the Workspace's AWS account, it can be
    attached only by updating an active Workspace. On that platform, the key is
    validated against this Workspace when it is attached, so a key-policy problem
    is reported as an error on the request that attaches it.

    This field is write-once: after a key is attached to a Workspace, it cannot be
    detached or replaced. To rotate key material, rotate the underlying key in your
    cloud KMS; the `external_key_id` stays the same.

  - `name: string`

    Name of the Workspace.

  - `tags: map[string]`

    User-defined tags as string key-value pairs. Keys may not begin with `anthropic`.

  - `user_profile_id: string or null`

    ID of the user profile attached to the Workspace, or `null` if it has none. Every inference request through a Workspace that has a user profile must name that profile.

  - `inference_data_privacy: optional BetaInferenceDataPrivacy`

    Where the Workspace's retained inference data and transcript copies go, and whether Anthropic's human review applies. The API returns this object only if you send `efs-2026-10-01` in the `anthropic-beta` header. The object includes `safeguards_storage` even if your organization doesn't have External Storage enabled. Each of the object's other fields appears only if the corresponding feature is enabled.

    - `human_review: optional BetaAnthropicHumanReview`

      The Workspace's human review setting. Human review is off only while this is `disabled` and Anthropic's approval stands.

      - `type: "disabled" or "enabled"`

        - `"disabled"`

        - `"enabled"`

    - `safeguards_storage: optional BetaStorageMember`

      Where the data that Anthropic's safeguards systems retain for the Workspace goes. `external` sends it to the External Storage that `external_storage_id` names. `internal` means no External Storage: the data goes to Anthropic's storage or, on a cloud provider's platform, to that provider's storage. `none` means that the organization's zero data retention applies, even if External Storage is still attached. A recent change may not have taken effect yet.

      - `BetaInternalStorage object`

        No External Storage for this purpose.

        - `type: "internal"`

          default: internal

      - `BetaExternalStorageMember object`

        The organization's External Storage that `external_storage_id` names.

        - `type: "external"`

          default: external

        - `external_storage_id: string`

          The External Storage ID, which starts with `estrg_`. On Claude Platform on AWS, storage whose `provider_config.type` is `aws` uses its bucket ARN as its ID instead: `arn:<partition>:s3:::<bucket_name>`, where `<partition>` is the partition of the bucket's region.

      - `BetaNoStorage object`

        The organization's zero data retention applies. For `safeguards_storage` only.

        - `type: "none"`

          default: none

    - `transcripts_storage: optional BetaStorageMember`

      Where copies of the Workspace's transcripts and its cases (Anthropic's safety findings about those transcripts) go. `external` sends them to the External Storage that `external_storage_id` names. `internal` means no External Storage, so no copies are made. A recent change may not have taken effect yet.

#### Errors

Any method can also return the general [HTTP errors](https://platform.claude.com/docs/en/api/errors?sdk=http).

Each code below is the value of `error.details.error_code` in the response body.

- `sandbox_egress_restricted` (HTTP status 403)

  The request came from a Claude sandbox with restricted network access, and such a sandbox is not allowed to make this request. Send it from outside the sandbox, or from a sandbox with unrestricted network access.

- `storage_attached_during_archive` (HTTP status 409)

  The Workspace was archived, but External Storage was attached to it during the archive and is still attached. To detach it, archive the Workspace again as a caller with the `data-controls:external-storage:attach` permission.
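A minimal sketch of handling `storage_attached_during_archive` by archiving a second time, assuming `jq` is installed. `STORAGE_ADMIN_TOKEN` is a hypothetical credential for a caller with the `data-controls:external-storage:attach` permission, and the helper names `archive_as` and `archive_workspace` are also hypothetical.

```bash
# Hypothetical helper: $1 = bearer credential, $2 = Workspace ID.
archive_as() {
  curl -sS "https://api.anthropic.com/v1/organizations/workspaces/$2/archive" \
      -X POST \
      -H 'Content-Length: 0' \
      -H 'anthropic-version: 2026-10-21' \
      -H "Authorization: Bearer $1"
}

# Hypothetical helper: archives $1 and prints the final response body.
# Assumption: STORAGE_ADMIN_TOKEN holds data-controls:external-storage:attach.
archive_workspace() {
  body=$(archive_as "$ANTHROPIC_API_KEY" "$1") || return 1
  code=$(printf '%s' "$body" | jq -r '.error.details.error_code // empty')
  if [ "$code" = storage_attached_during_archive ]; then
    # Already archived; the second call detaches the storage.
    body=$(archive_as "$STORAGE_ADMIN_TOKEN" "$1") || return 1
  fi
  printf '%s\n' "$body"
}
```

The sketch omits curl's `-f` flag so that the error body stays available for inspection.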

#### Example

```bash
curl https://api.anthropic.com/v1/organizations/workspaces/$WORKSPACE_ID/archive \
    -X POST \
    -H 'Content-Length: 0' \
    -H 'anthropic-version: 2026-10-21' \
    -H 'anthropic-beta: efs-2026-10-01' \
    -H "Authorization: Bearer $ANTHROPIC_API_KEY"
```

##### Response (200)

```json
{
  "id": "wrkspc_01AbCdEfGhJkLmNpQrStUvWx",
  "archived_at": "2024-11-01T23:59:27.427722Z",
  "compartment_id": "f8a7b6c5-4d3e-4f1a-8b9c-0d1e2f3a4b5c",
  "created_at": "2024-10-30T23:58:27.427722Z",
  "data_residency": {
    "allowed_inference_geos": "unrestricted",
    "default_inference_geo": "global",
    "workspace_geo": "us"
  },
  "display_color": "#6C5BB9",
  "external_key_id": "ekey_01SDCCSbTxrXDpWc1phhtcfK",
  "name": "Workspace Name",
  "tags": {
    "env": "prod",
    "team": "platform"
  },
  "type": "workspace",
  "user_profile_id": "uprof_01SDCCSbTxrXDpWc1phhtcfK",
  "inference_data_privacy": {
    "human_review": {
      "type": "disabled"
    },
    "safeguards_storage": {
      "type": "internal"
    },
    "transcripts_storage": {
      "type": "internal"
    }
  }
}
```

#### Example (Claude Platform on AWS)

```bash
curl https://aws-external-anthropic.$AWS_REGION.api.aws/v1/organizations/workspaces/$WORKSPACE_ID/archive \
    -X POST \
    -H 'anthropic-version: 2026-10-21' \
    --aws-sigv4 "aws:amz:$AWS_REGION:aws-external-anthropic" \
    --user "$AWS_ACCESS_KEY_ID:$AWS_SECRET_ACCESS_KEY" \
    -H "x-amz-security-token: $AWS_SESSION_TOKEN" \
    -H "anthropic-workspace-id: $ANTHROPIC_AWS_WORKSPACE_ID"
```

#### Example (Google Cloud, Anthropic managed)

```bash
curl https://claude.googleapis.com/v1/projects/$ANTHROPIC_GOOGLE_CLOUD_PROJECT/locations/global/claudeOrganization/invoke/v1/organizations/workspaces/$WORKSPACE_ID/archive \
    -X POST \
    -H 'Content-Length: 0' \
    -H 'anthropic-version: 2026-10-21' \
    -H "Authorization: Bearer $(gcloud auth application-default print-access-token)"
```

## Organization › Workspaces › Rate Limits

### List Workspace Rate Limits

**GET** `/v1/organizations/workspaces/{workspace_id}/rate_limits`

List a workspace's rate limits.

By default, returns only the groups and limiter types that have a
workspace-level override. With `include_inherited=true`, returns every
group with organization-level limits the workspace can see, listing for
each the values it inherits from the organization as well as its own
overrides. Each value's `source` says whether it is inherited or an override.

When `limit` is omitted, every matching entry is returned in a single
page; when `limit` truncates the result, follow `next_page` to fetch
the remaining entries.
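A minimal sketch of following the cursor, assuming `jq` is installed and that `next_page` is a top-level response field that is `null` on the last page. The helper name `list_rate_limits` and the page size of 100 are illustrative choices.

```bash
# Hypothetical helper: prints every rate-limit entry for Workspace $1, one JSON object per line.
# Assumption: next_page is top-level and null on the last page.
list_rate_limits() {
  page=''
  while :; do
    # The page parameter is added only after the first response supplies a cursor.
    body=$(curl -sSf -G "https://api.anthropic.com/v1/organizations/workspaces/$1/rate_limits" \
        --data-urlencode 'limit=100' \
        ${page:+--data-urlencode "page=$page"} \
        -H 'anthropic-version: 2026-10-21' \
        -H "Authorization: Bearer $ANTHROPIC_API_KEY") || return 1
    printf '%s' "$body" | jq -c '.data[]'
    page=$(printf '%s' "$body" | jq -r '.next_page // empty')
    [ -n "$page" ] || break
  done
}
```

The cursor is opaque, so the sketch URL-encodes it and passes it back unmodified.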

#### Path parameters

- `workspace_id: string`

  The ID of the workspace.

#### Query parameters

- `group_type: optional "batch" or "files" or "model_group" or 3 more`

  Filter by group type.

  - `"batch"`

  - `"files"`

  - `"model_group"`

  - `"skills"`

  - `"token_count"`

  - `"web_search"`

- `include_inherited: optional boolean`

  Also list the limiter values the workspace inherits from the organization, including groups with no workspace-level override.

  default: false

- `limit: optional number`

  Maximum number of items to return per page. Ranges from `1` to `1000`.

  When omitted, every remaining entry is returned in a single page and `next_page` is `null`.

  minimum: 1, maximum: 1000

- `page: optional string`

  Opaque cursor from a previous response's `next_page`.
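A minimal sketch of listing both inherited values and overrides for one group type, assuming `group_type` and `include_inherited` can be combined in one request. The helper name `limits_for_group` is hypothetical.

```bash
# Hypothetical helper: $1 = Workspace ID, $2 = group type (for example, model_group).
# Assumption: the two filters can be combined.
# limit is omitted, so every matching entry arrives in a single page.
limits_for_group() {
  curl -sS -G "https://api.anthropic.com/v1/organizations/workspaces/$1/rate_limits" \
      --data-urlencode "group_type=$2" \
      --data-urlencode 'include_inherited=true' \
      -H 'anthropic-version: 2026-10-21' \
      -H "Authorization: Bearer $ANTHROPIC_API_KEY"
}
```

For example, `limits_for_group "$WORKSPACE_ID" model_group` requests only model-group entries.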

#### Headers

- `"anthropic-version": optional string`

  The version of the Claude API you want to use.

  Read more about versioning and our version history [here](https://platform.claude.com/docs/en/api/versioning?sdk=http).

#### Returns

- `data: array of BetaWorkspaceRateLimit`

  Rate-limit entries for the workspace: one per group with at least one override, or, with `include_inherited` set to `true`, one per group the workspace can see that has organization-level limits.

  - `type: "workspace_rate_limit"`

    Object type. Always `workspace_rate_limit` for workspace rate-limit entries.

    default: workspace_rate_limit

  - `group: BetaOrganizationRateLimitModelGroup or BetaOrganizationRateLimitBatchGroup or BetaOrganizationRateLimitTokenCountGroup or 3 more`

    The rate-limit group this entry's limits apply to.

    - `BetaOrganizationRateLimitModelGroup object`

      - `type: "model_group"`

        Always `model_group`: a family of models.

        default: model_group

      - `id: string`

        Opaque identifier of the rate-limit group (for example, `rlg_01VPTCmyiu5ZLsWkcxYG2pY8`). It is the same in every organization and never changes, unlike the entry's own identifier, which differs per organization.

      - `display_name: string`

        Human-readable name of the model group (for example, `Claude Sonnet 4.x`). For display only; it may change.

    - `BetaOrganizationRateLimitBatchGroup object`

      - `type: "batch"`

        Always `batch`: the Message Batches API.

        default: batch

      - `id: string`

        Opaque identifier of the rate-limit group (for example, `rlg_01VPTCmyiu5ZLsWkcxYG2pY8`). It is the same in every organization and never changes, unlike the entry's own identifier, which differs per organization.

    - `BetaOrganizationRateLimitTokenCountGroup object`

      - `type: "token_count"`

        Always `token_count`: the Token Count API.

        default: token_count

      - `id: string`

        Opaque identifier of the rate-limit group (for example, `rlg_01VPTCmyiu5ZLsWkcxYG2pY8`). It is the same in every organization and never changes, unlike the entry's own identifier, which differs per organization.

    - `BetaOrganizationRateLimitFilesGroup object`

      - `type: "files"`

        Always `files`: the Files API.

        default: files

      - `id: string`

        Opaque identifier of the rate-limit group (for example, `rlg_01VPTCmyiu5ZLsWkcxYG2pY8`). It is the same in every organization and never changes, unlike the entry's own identifier, which differs per organization.

    - `BetaOrganizationRateLimitSkillsGroup object`

      - `type: "skills"`

        Always `skills`: the Skills API.

        default: skills

      - `id: string`

        Opaque identifier of the rate-limit group (for example, `rlg_01VPTCmyiu5ZLsWkcxYG2pY8`). It is the same in every organization and never changes, unlike the entry's own identifier, which differs per organization.

    - `BetaOrganizationRateLimitWebSearchGroup object`

      - `type: "web_search"`

        Always `web_search`: the Messages API web search tool.

        default: web_search

      - `id: string`

        Opaque identifier of the rate-limit group (for example, `rlg_01VPTCmyiu5ZLsWkcxYG2pY8`). It is the same in every organization and never changes, unlike the entry's own identifier, which differs per organization.

  - `limits: array of BetaWorkspaceRateLimitValue`

    The workspace's limiter values for this group. By default only the limiter types with a workspace-level override are listed. With `include_inherited` set to `true`, the limiter types the workspace inherits from the organization are listed too, each marked by `source`.

    - `type: string`

      The limiter type (for example, `requests_per_minute` or `input_tokens_per_minute_cache_aware`).

    - `org_limit: number or null`

      The organization-level value for the same limiter type, for reference. `null` when the organization has no limit configured for this limiter type.

    - `source: BetaWorkspaceRateLimitWorkspaceSource or BetaWorkspaceRateLimitOrganizationSource`

      Where `value` comes from. `organization` values are listed only when `include_inherited` is `true`, and then `value` equals `org_limit`.

      - `BetaWorkspaceRateLimitWorkspaceSource object`

        - `type: "workspace"`

          Always `workspace`: a workspace-level override is stored.

          default: workspace

      - `BetaWorkspaceRateLimitOrganizationSource object`

        - `type: "organization"`

          Always `organization`: no workspace-level override is stored, so the organization's value applies.

          default: organization

    - `value: number`

      The workspace's value for this limiter type: the workspace-level override when `source.type` is `workspace`, otherwise the organization's value.

  - `models: array of string or null`

    Model names this entry's limits apply to, including aliases. `null` when `group.type` is not `"model_group"`. The list covers the models this workspace has access to, so it can differ between workspaces.

  - `rate_limit_id: string`

    The `id` of the organization's rate-limit entry that this workspace entry applies to.

  - `workspace_id: string`

    ID of the Workspace this entry applies to.

- `next_page: string or null`

  Opaque cursor for the next page of results, or `null` when no entries remain beyond this response.
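
A minimal sketch of flattening this response into one row per limiter value, so overrides can be compared with `org_limit`. It assumes `jq` is installed; the function name `summarize_limits` and the `none` marker for a `null` organization limit are illustrative.

```bash
# Hypothetical helper: reads a list response on stdin and prints tab-separated rows:
# group id, limiter type, source, value, organization limit.
summarize_limits() {
  jq -r '.data[]
    | .group.id as $group
    | .limits[]
    | [$group, .type, .source.type, .value, (.org_limit // "none")]
    | @tsv'
}
```

Pipe the response body into it. Rows whose third column is `workspace` are overrides.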

#### Example

```bash
curl https://api.anthropic.com/v1/organizations/workspaces/$WORKSPACE_ID/rate_limits \
    -H 'anthropic-version: 2026-10-21' \
    -H "Authorization: Bearer $ANTHROPIC_API_KEY"
```

##### Response (200)

```json
{
  "data": [
    {
      "group": {
        "id": "id",
        "display_name": "display_name",
        "type": "model_group"
      },
      "limits": [
        {
          "org_limit": 0,
          "source": {
            "type": "workspace"
          },
          "type": "type",
          "value": 0
        }
      ],
      "models": [
        "string"
      ],
      "rate_limit_id": "rate_limit_id",
      "type": "workspace_rate_limit",
      "workspace_id": "workspace_id"
    }
  ],
  "next_page": "next_page"
}
```

#### Example (Claude Platform on AWS)

```bash
curl https://aws-external-anthropic.$AWS_REGION.api.aws/v1/organizations/workspaces/$WORKSPACE_ID/rate_limits \
    -H 'anthropic-version: 2026-10-21' \
    --aws-sigv4 "aws:amz:$AWS_REGION:aws-external-anthropic" \
    --user "$AWS_ACCESS_KEY_ID:$AWS_SECRET_ACCESS_KEY" \
    -H "x-amz-security-token: $AWS_SESSION_TOKEN" \
    -H "anthropic-workspace-id: $ANTHROPIC_AWS_WORKSPACE_ID"
```

#### Example (Google Cloud, Anthropic managed)

```bash
curl https://claude.googleapis.com/v1/projects/$ANTHROPIC_GOOGLE_CLOUD_PROJECT/locations/global/claudeOrganization/invoke/v1/organizations/workspaces/$WORKSPACE_ID/rate_limits \
    -H 'anthropic-version: 2026-10-21' \
    -H "Authorization: Bearer $(gcloud auth application-default print-access-token)"
```

### Set Workspace Rate Limits

**POST** `/v1/organizations/workspaces/{workspace_id}/rate_limits/{rate_limit_id}`

Set or clear rate-limit overrides for one rate-limit group in a workspace.

Only the limiter types named in `limits` change: an integer `value` sets
that type's override and `null` clears it. Types not named keep their
current value. A value above the organization's own limit is stored, but
the organization limit still applies, so the lower of the two is
enforced.
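
A minimal sketch of that rule for a single limiter type, assuming the organization has a limit configured for it. The function name `enforced_limit` and the numbers are hypothetical.

```bash
# Hypothetical helper: $1 is the workspace override (or "null"), $2 the organization limit.
# Assumes the organization limit is a number.
enforced_limit() {
  if [ "$1" = null ] || [ "$1" -gt "$2" ]; then
    echo "$2"   # no override, or an override above the organization limit
  else
    echo "$1"   # the override is the lower (or equal) value
  fi
}

enforced_limit 500 1000    # prints 500
enforced_limit 2000 1000   # prints 1000
enforced_limit null 1000   # prints 1000
```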

Returns the targeted group's entry with this request applied, in the same shape that
`GET /v1/organizations/workspaces/{workspace_id}/rate_limits` returns for each entry.
Changes take effect within about an hour.
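
A minimal sketch of setting one override and clearing another in the same request. The function name `set_rpm_clear_otpm` is hypothetical, and it assumes both limiter types apply to the targeted group.

```bash
# Hypothetical helper. Arguments: workspace id, rate limit id, requests per minute.
# Assumes both limiter types apply to the targeted group.
set_rpm_clear_otpm() {
  local body
  # An integer sets the override; null clears it. Other limiter types are not named,
  # so they keep their current value.
  body=$(printf '{"limits":[{"type":"requests_per_minute","value":%d},{"type":"output_tokens_per_minute","value":null}]}' "$3")
  curl -sS --fail \
    "https://api.anthropic.com/v1/organizations/workspaces/$1/rate_limits/$2" \
    -H 'Content-Type: application/json' \
    -H 'anthropic-version: 2026-10-21' \
    -H "Authorization: Bearer $ANTHROPIC_API_KEY" \
    -d "$body"
}
```

Call it as `set_rpm_clear_otpm "$WORKSPACE_ID" "$RATE_LIMIT_ID" 500`.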

#### Path parameters

- `workspace_id: string`

  The ID of the workspace.

- `rate_limit_id: string`

  The `id` of the organization's rate-limit entry to set overrides for.

#### Headers

- `"anthropic-version": optional string`

  The version of the Claude API you want to use.

  Read more about versioning and our version history [here](https://platform.claude.com/docs/en/api/versioning?sdk=http).

#### Body parameters

- `limits: array of BetaWorkspaceRateLimitUpdateValue`

  Limits to set or clear. Limiter types not listed are unchanged.

  minItems: 1, maxItems: 16

  - `type: BetaWorkspaceRateLimitType`

    The limiter type. `input_tokens_per_minute` counts every input token, including cache reads. `input_tokens_per_minute_cache_aware` does not count cache reads; on current models, the organization's input-token limit usually has this type. A workspace limit of either type applies alongside the organization's limit, not in place of it. Because cache reads count toward an `input_tokens_per_minute` limit, such a limit can reject requests that read mostly from the cache even while the organization's limit still has room.

    - `"fast_itpmca"`

    - `"fast_otpm"`

    - `"input_tokens_per_minute"`

    - `"input_tokens_per_minute_cache_aware"`

    - `"output_tokens_per_minute"`

    - `"requests_per_minute"`

    - `"tokens_per_day"`

    - `"tokens_per_minute"`

    - `"tool_uses_per_second"`

  - `value: number or null`

    New limit value. Set to `null` to clear the workspace override and fall back to the organization limit.

    minimum: 0, maximum: 9007199254740991
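
A minimal sketch of how the two input-token limiter types count the same request differently. The function name `counted_input_tokens` and the token counts are hypothetical, and it assumes input tokens split cleanly into cache reads and everything else.

```bash
# Hypothetical helper. Arguments: limiter type, tokens not read from cache, cache-read tokens.
counted_input_tokens() {
  case "$1" in
    input_tokens_per_minute) echo $(( $2 + $3 )) ;;     # cache reads count
    input_tokens_per_minute_cache_aware) echo "$2" ;;   # cache reads do not count
    *) echo "unsupported limiter type: $1" >&2; return 1 ;;
  esac
}

counted_input_tokens input_tokens_per_minute 2000 48000              # prints 50000
counted_input_tokens input_tokens_per_minute_cache_aware 2000 48000  # prints 2000
```

With these numbers, one cache-heavy request uses 25 times more of an `input_tokens_per_minute` limit than of a cache-aware one.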

#### Returns

- `BetaWorkspaceRateLimit object`

  - `type: "workspace_rate_limit"`

    Object type. Always `workspace_rate_limit` for workspace rate-limit entries.

    default: workspace_rate_limit

  - `group: BetaOrganizationRateLimitModelGroup or BetaOrganizationRateLimitBatchGroup or BetaOrganizationRateLimitTokenCountGroup or 3 more`

    The rate-limit group this entry's limits apply to.

    - `BetaOrganizationRateLimitModelGroup object`

      - `type: "model_group"`

        Always `model_group`: a family of models.

        default: model_group

      - `id: string`

        Opaque identifier of the rate-limit group (for example, `rlg_01VPTCmyiu5ZLsWkcxYG2pY8`). It is the same in every organization and never changes, unlike the entry's own identifier, which differs per organization.

      - `display_name: string`

        Human-readable name of the model group (for example, `Claude Sonnet 4.x`). For display only; it may change.

    - `BetaOrganizationRateLimitBatchGroup object`

      - `type: "batch"`

        Always `batch`: the Message Batches API.

        default: batch

      - `id: string`

        Opaque identifier of the rate-limit group (for example, `rlg_01VPTCmyiu5ZLsWkcxYG2pY8`). It is the same in every organization and never changes, unlike the entry's own identifier, which differs per organization.

    - `BetaOrganizationRateLimitTokenCountGroup object`

      - `type: "token_count"`

        Always `token_count`: the Token Count API.

        default: token_count

      - `id: string`

        Opaque identifier of the rate-limit group (for example, `rlg_01VPTCmyiu5ZLsWkcxYG2pY8`). It is the same in every organization and never changes, unlike the entry's own identifier, which differs per organization.

    - `BetaOrganizationRateLimitFilesGroup object`

      - `type: "files"`

        Always `files`: the Files API.

        default: files

      - `id: string`

        Opaque identifier of the rate-limit group (for example, `rlg_01VPTCmyiu5ZLsWkcxYG2pY8`). It is the same in every organization and never changes, unlike the entry's own identifier, which differs per organization.

    - `BetaOrganizationRateLimitSkillsGroup object`

      - `type: "skills"`

        Always `skills`: the Skills API.

        default: skills

      - `id: string`

        Opaque identifier of the rate-limit group (for example, `rlg_01VPTCmyiu5ZLsWkcxYG2pY8`). It is the same in every organization and never changes, unlike the entry's own identifier, which differs per organization.

    - `BetaOrganizationRateLimitWebSearchGroup object`

      - `type: "web_search"`

        Always `web_search`: the Messages API web search tool.

        default: web_search

      - `id: string`

        Opaque identifier of the rate-limit group (for example, `rlg_01VPTCmyiu5ZLsWkcxYG2pY8`). It is the same in every organization and never changes, unlike the entry's own identifier, which differs per organization.

  - `limits: array of BetaWorkspaceRateLimitValue`

    The workspace's limiter values for this group. By default only the limiter types with a workspace-level override are listed. When the list endpoint is called with `include_inherited` set to `true`, the limiter types the workspace inherits from the organization are listed too, each marked by `source`.

    - `type: string`

      The limiter type (for example, `requests_per_minute` or `input_tokens_per_minute_cache_aware`).

    - `org_limit: number or null`

      The organization-level value for the same limiter type, for reference. `null` when the organization has no limit configured for this limiter type.

    - `source: BetaWorkspaceRateLimitWorkspaceSource or BetaWorkspaceRateLimitOrganizationSource`

      Where `value` comes from. `organization` values are listed only when `include_inherited` is `true`, and then `value` equals `org_limit`.

      - `BetaWorkspaceRateLimitWorkspaceSource object`

        - `type: "workspace"`

          Always `workspace`: a workspace-level override is stored.

          default: workspace

      - `BetaWorkspaceRateLimitOrganizationSource object`

        - `type: "organization"`

          Always `organization`: no workspace-level override is stored, so the organization's value applies.

          default: organization

    - `value: number`

      The workspace's value for this limiter type: the workspace-level override when `source.type` is `workspace`, otherwise the organization's value.

  - `models: array of string or null`

    Model names this entry's limits apply to, including aliases. `null` when `group.type` is not `"model_group"`. The list covers the models this workspace has access to, so it can differ between workspaces.

  - `rate_limit_id: string`

    The `id` of the organization's rate-limit entry that this workspace entry applies to.

  - `workspace_id: string`

    ID of the Workspace this entry applies to.

#### Errors

Any method can also return the general [HTTP errors](https://platform.claude.com/docs/en/api/errors?sdk=http).

Each code below is the value of `error.details.error_code` in the response body.

- `sandbox_egress_restricted` (HTTP status 403)

  The request came from a Claude sandbox with restricted network access, which is not allowed to make this request. Send it from outside the sandbox, or from a sandbox with unrestricted network access.

#### Example

```bash
curl https://api.anthropic.com/v1/organizations/workspaces/$WORKSPACE_ID/rate_limits/$RATE_LIMIT_ID \
    -H 'Content-Type: application/json' \
    -H 'anthropic-version: 2026-10-21' \
    -H "Authorization: Bearer $ANTHROPIC_API_KEY" \
    -d '{
          "limits": [
            {
              "type": "fast_itpmca",
              "value": 0
            }
          ]
        }'
```

##### Response (200)

```json
{
  "group": {
    "id": "id",
    "display_name": "display_name",
    "type": "model_group"
  },
  "limits": [
    {
      "org_limit": 0,
      "source": {
        "type": "workspace"
      },
      "type": "type",
      "value": 0
    }
  ],
  "models": [
    "string"
  ],
  "rate_limit_id": "rate_limit_id",
  "type": "workspace_rate_limit",
  "workspace_id": "workspace_id"
}
```

#### Example (Claude Platform on AWS)

```bash
curl https://aws-external-anthropic.$AWS_REGION.api.aws/v1/organizations/workspaces/$WORKSPACE_ID/rate_limits/$RATE_LIMIT_ID \
    -H 'Content-Type: application/json' \
    -H 'anthropic-version: 2026-10-21' \
    --aws-sigv4 "aws:amz:$AWS_REGION:aws-external-anthropic" \
    --user "$AWS_ACCESS_KEY_ID:$AWS_SECRET_ACCESS_KEY" \
    -H "x-amz-security-token: $AWS_SESSION_TOKEN" \
    -H "anthropic-workspace-id: $ANTHROPIC_AWS_WORKSPACE_ID" \
    -d '{
          "limits": [
            {
              "type": "fast_itpmca",
              "value": 0
            }
          ]
        }'
```

## Organization › Workspaces › Members

### List Workspace Members

**GET** `/v1/organizations/workspaces/{workspace_id}/members`

List the members of a workspace and their roles.

#### Path parameters

- `workspace_id: string`

  ID of the Workspace.

#### Query parameters

- `after_id: optional string`

  ID of the object to use as a cursor for pagination. When provided, returns the page of results immediately after this object.

- `before_id: optional string`

  ID of the object to use as a cursor for pagination. When provided, returns the page of results immediately before this object.

- `limit: optional number`

  Number of items to return per page.

  Defaults to `20`. Ranges from `1` to `1000`.

  default: 20, minimum: 1, maximum: 1000

#### Headers

- `"anthropic-version": optional string`

  The version of the Claude API you want to use.

  Read more about versioning and our version history [here](https://platform.claude.com/docs/en/api/versioning?sdk=http).

#### Returns

- `data: array of BetaWorkspaceMember`

  - `type: "workspace_member"`

    Object type.

    For Workspace Members, this is always `"workspace_member"`.

    default: workspace_member

  - `user_id: string`

    ID of the User.

  - `workspace_id: string`

    ID of the Workspace.

  - `workspace_role: BetaWorkspaceRole`

    Role of the Workspace Member.

    - `"workspace_admin"`

    - `"workspace_billing"`

    - `"workspace_developer"`

    - `"workspace_restricted_developer"`

    - `"workspace_user"`

- `first_id: string or null`

  First ID in the `data` list. Can be used as the `before_id` for the previous page.

- `has_more: boolean`

  Indicates whether there are more results in the requested page direction.

- `last_id: string or null`

  Last ID in the `data` list. Can be used as the `after_id` for the next page.
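
A minimal sketch of paging forward with `has_more`, `last_id`, and `after_id`. It assumes `jq` is installed; the function name `list_workspace_members` and the page size of `100` are illustrative.

```bash
# Hypothetical helper: prints user id and role, tab-separated, for every member.
# Assumes jq is installed and ANTHROPIC_API_KEY is set.
list_workspace_members() {
  local workspace_id="$1" after_id="" body
  while :; do
    # Send after_id only after the first request.
    if [ -n "$after_id" ]; then set -- --data-urlencode "after_id=$after_id"; else set --; fi
    body=$(curl -sS --fail -G \
      "https://api.anthropic.com/v1/organizations/workspaces/$workspace_id/members" \
      -H 'anthropic-version: 2026-10-21' \
      -H "Authorization: Bearer $ANTHROPIC_API_KEY" \
      --data-urlencode 'limit=100' "$@") || return 1
    printf '%s\n' "$body" | jq -r '.data[] | [.user_id, .workspace_role] | @tsv'
    # Stop when the API reports no further results in this direction.
    [ "$(printf '%s\n' "$body" | jq -r '.has_more')" = true ] || break
    after_id=$(printf '%s\n' "$body" | jq -r '.last_id')
  done
}
```

Paging backward works the same way with `first_id` and `before_id`.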

#### Example

```bash
curl https://api.anthropic.com/v1/organizations/workspaces/$WORKSPACE_ID/members \
    -H 'anthropic-version: 2026-10-21' \
    -H "Authorization: Bearer $ANTHROPIC_API_KEY"
```

##### Response (200)

```json
{
  "data": [
    {
      "type": "workspace_member",
      "user_id": "user_01WxYzAbCdEfGhJkMnPqRsTu",
      "workspace_id": "wrkspc_01AbCdEfGhJkLmNpQrStUvWx",
      "workspace_role": "workspace_admin"
    }
  ],
  "first_id": "first_id",
  "has_more": true,
  "last_id": "last_id"
}
```

### Create Workspace Member

**POST** `/v1/organizations/workspaces/{workspace_id}/members`

Add a user to a workspace with the given `workspace_role`.

#### Path parameters

- `workspace_id: string`

  ID of the Workspace.

#### Headers

- `"anthropic-version": optional string`

  The version of the Claude API you want to use.

  Read more about versioning and our version history [here](https://platform.claude.com/docs/en/api/versioning?sdk=http).

#### Body parameters

- `user_id: string`

  ID of the User.

- `workspace_role: BetaNoBillingWorkspaceRole`

  Role of the new Workspace Member. Cannot be `workspace_billing`.

  - `"workspace_admin"`

  - `"workspace_developer"`

  - `"workspace_restricted_developer"`

  - `"workspace_user"`
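
A minimal sketch of checking the role on the client before sending the request, since `workspace_billing` is not accepted here. The function name `add_workspace_member` and its exit code `2` are hypothetical.

```bash
# Hypothetical helper. Arguments: workspace id, user id, role.
add_workspace_member() {
  # Allow only the roles this endpoint accepts.
  case "$3" in
    workspace_admin|workspace_developer|workspace_restricted_developer|workspace_user) ;;
    *) echo "role not accepted on create: $3" >&2; return 2 ;;
  esac
  curl -sS --fail \
    "https://api.anthropic.com/v1/organizations/workspaces/$1/members" \
    -H 'Content-Type: application/json' \
    -H 'anthropic-version: 2026-10-21' \
    -H "Authorization: Bearer $ANTHROPIC_API_KEY" \
    -d "{\"user_id\": \"$2\", \"workspace_role\": \"$3\"}"
}
```

Call it as `add_workspace_member "$WORKSPACE_ID" "$USER_ID" workspace_developer`.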

#### Returns

- `BetaWorkspaceMember object`

  - `type: "workspace_member"`

    Object type.

    For Workspace Members, this is always `"workspace_member"`.

    default: workspace_member

  - `user_id: string`

    ID of the User.

  - `workspace_id: string`

    ID of the Workspace.

  - `workspace_role: BetaWorkspaceRole`

    Role of the Workspace Member.

    - `"workspace_admin"`

    - `"workspace_billing"`

    - `"workspace_developer"`

    - `"workspace_restricted_developer"`

    - `"workspace_user"`

#### Errors

Any method can also return the general [HTTP errors](https://platform.claude.com/docs/en/api/errors?sdk=http).

Each code below is the value of `error.details.error_code` in the response body.

- `workspace_member_limit_exceeded` (HTTP status 400)

  The workspace has reached the member limit that Anthropic set for it.

- `sandbox_egress_restricted` (HTTP status 403)

  The request came from a Claude sandbox with restricted network access, which is not allowed to make this request. Send it from outside the sandbox, or from a sandbox with unrestricted network access.
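
A minimal sketch of branching on `error.details.error_code` in an error response. It assumes `jq` is installed; the function name `describe_member_error` and its messages are illustrative.

```bash
# Hypothetical helper: reads an error response body on stdin and prints a short hint.
describe_member_error() {
  local code
  # Yields an empty string when the body has no error code.
  code=$(jq -r '.error.details.error_code // empty')
  case "$code" in
    workspace_member_limit_exceeded) echo "workspace member limit reached" ;;
    sandbox_egress_restricted) echo "retry from outside the restricted sandbox" ;;
    *) echo "see the general HTTP errors" ;;
  esac
}
```

Leave out curl's `--fail` flag when capturing the body for this helper, because `--fail` suppresses the response body on HTTP errors.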

#### Example

```bash
curl https://api.anthropic.com/v1/organizations/workspaces/$WORKSPACE_ID/members \
    -H 'Content-Type: application/json' \
    -H 'anthropic-version: 2026-10-21' \
    -H "Authorization: Bearer $ANTHROPIC_API_KEY" \
    -d '{
          "user_id": "user_01WxYzAbCdEfGhJkMnPqRsTu",
          "workspace_role": "workspace_admin"
        }'
```

##### Response (200)

```json
{
  "type": "workspace_member",
  "user_id": "user_01WxYzAbCdEfGhJkMnPqRsTu",
  "workspace_id": "wrkspc_01AbCdEfGhJkLmNpQrStUvWx",
  "workspace_role": "workspace_admin"
}
```

### Get Workspace Member

**GET** `/v1/organizations/workspaces/{workspace_id}/members/{user_id}`

Retrieve a user's membership in a workspace, including their role.

#### Path parameters

- `workspace_id: string`

  ID of the Workspace.

- `user_id: string`

  ID of the User.

#### Headers

- `"anthropic-version": optional string`

  The version of the Claude API you want to use.

  Read more about versioning and our version history [here](https://platform.claude.com/docs/en/api/versioning?sdk=http).

#### Returns

- `BetaWorkspaceMember object`

  - `type: "workspace_member"`

    Object type.

    For Workspace Members, this is always `"workspace_member"`.

    default: workspace_member

  - `user_id: string`

    ID of the User.

  - `workspace_id: string`

    ID of the Workspace.

  - `workspace_role: BetaWorkspaceRole`

    Role of the Workspace Member.

    - `"workspace_admin"`

    - `"workspace_billing"`

    - `"workspace_developer"`

    - `"workspace_restricted_developer"`

    - `"workspace_user"`

#### Example

```bash
curl https://api.anthropic.com/v1/organizations/workspaces/$WORKSPACE_ID/members/$USER_ID \
    -H 'anthropic-version: 2026-10-21' \
    -H "Authorization: Bearer $ANTHROPIC_API_KEY"
```

##### Response (200)

```json
{
  "type": "workspace_member",
  "user_id": "user_01WxYzAbCdEfGhJkMnPqRsTu",
  "workspace_id": "wrkspc_01AbCdEfGhJkLmNpQrStUvWx",
  "workspace_role": "workspace_admin"
}
```

### Update Workspace Member

**POST** `/v1/organizations/workspaces/{workspace_id}/members/{user_id}`

Change a workspace member's role.

#### Path parameters

- `workspace_id: string`

  ID of the Workspace.

- `user_id: string`

  ID of the User.

#### Headers

- `"anthropic-version": optional string`

  The version of the Claude API you want to use.

  Read more about versioning and our version history [here](https://platform.claude.com/docs/en/api/versioning?sdk=http).

#### Body parameters

- `workspace_role: BetaWorkspaceRole`

  New workspace role for the User.

  - `"workspace_admin"`

  - `"workspace_billing"`

  - `"workspace_developer"`

  - `"workspace_restricted_developer"`

  - `"workspace_user"`

#### Returns

- `BetaWorkspaceMember object`

  - `type: "workspace_member"`

    Object type.

    For Workspace Members, this is always `"workspace_member"`.

    default: workspace_member

  - `user_id: string`

    ID of the User.

  - `workspace_id: string`

    ID of the Workspace.

  - `workspace_role: BetaWorkspaceRole`

    Role of the Workspace Member.

    - `"workspace_admin"`

    - `"workspace_billing"`

    - `"workspace_developer"`

    - `"workspace_restricted_developer"`

    - `"workspace_user"`

#### Errors

Any method can also return the general [HTTP errors](https://platform.claude.com/docs/en/api/errors?sdk=http).

Each code below is the value of `error.details.error_code` in the response body.

- `workspace_member_limit_exceeded` (HTTP status 400)

  The workspace has reached the member limit that Anthropic set for it.

- `sandbox_egress_restricted` (HTTP status 403)

  The request came from a Claude sandbox with restricted network access, which is not allowed to make this request. Send it from outside the sandbox, or from a sandbox with unrestricted network access.

#### Example

```bash
curl https://api.anthropic.com/v1/organizations/workspaces/$WORKSPACE_ID/members/$USER_ID \
    -H 'Content-Type: application/json' \
    -H 'anthropic-version: 2026-10-21' \
    -H "Authorization: Bearer $ANTHROPIC_API_KEY" \
    -d '{
          "workspace_role": "workspace_admin"
        }'
```

##### Response (200)

```json
{
  "type": "workspace_member",
  "user_id": "user_01WxYzAbCdEfGhJkMnPqRsTu",
  "workspace_id": "wrkspc_01AbCdEfGhJkLmNpQrStUvWx",
  "workspace_role": "workspace_admin"
}
```

### Delete Workspace Member

**DELETE** `/v1/organizations/workspaces/{workspace_id}/members/{user_id}`

Remove a user from a workspace.

#### Path parameters

- `workspace_id: string`

  ID of the Workspace.

- `user_id: string`

  ID of the User.

#### Headers

- `"anthropic-version": optional string`

  The version of the Claude API you want to use.

  Read more about versioning and our version history [here](https://platform.claude.com/docs/en/api/versioning?sdk=http).

#### Returns

- `type: "workspace_member_deleted"`

  Deleted object type.

  For Workspace Members, this is always `"workspace_member_deleted"`.

  default: workspace_member_deleted

- `user_id: string`

  ID of the User.

- `workspace_id: string`

  ID of the Workspace.

#### Errors

Any method can also return the general [HTTP errors](https://platform.claude.com/docs/en/api/errors?sdk=http).

Each code below is the value of `error.details.error_code` in the response body.

- `sandbox_egress_restricted` (HTTP status 403)

  The request came from a Claude sandbox with restricted network access, which is not allowed to make this request. Send it from outside the sandbox, or from a sandbox with unrestricted network access.

#### Example

```bash
curl https://api.anthropic.com/v1/organizations/workspaces/$WORKSPACE_ID/members/$USER_ID \
    -X DELETE \
    -H 'anthropic-version: 2026-10-21' \
    -H "Authorization: Bearer $ANTHROPIC_API_KEY"
```

##### Response (200)

```json
{
  "type": "workspace_member_deleted",
  "user_id": "user_01WxYzAbCdEfGhJkMnPqRsTu",
  "workspace_id": "wrkspc_01AbCdEfGhJkLmNpQrStUvWx"
}
```

## Organization › Workspaces › Service Accounts

### List Service Account Workspace Members

**GET** `/v1/organizations/workspaces/{workspace_id}/service_accounts`

**Requires an OAuth access token with the `org:admin` scope**, from `ant auth login --scope org:admin` or a workload identity federation rule; Admin API keys are not accepted. See [Manage WIF with the Admin API](https://platform.claude.com/docs/en/manage-claude/wif-admin-api?sdk=http).

List the service accounts that are members of a workspace.

Each entry includes the service account's `workspace_role`. Use `limit`
and the `next_page` cursor to paginate. Archived workspaces return 400;
use `GET /service_accounts/{id}/workspaces` to audit memberships of an
archived workspace. The implicit default-workspace membership is not
included in this list. Memberships of archived service accounts are
omitted from the results.
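
A minimal sketch of paginating this list with an OAuth access token. It assumes `jq` is installed; the function name `list_workspace_service_accounts` and the variable `OAUTH_ACCESS_TOKEN` (holding a token with the `org:admin` scope) are hypothetical.

```bash
# Hypothetical helper: prints service account id and role, tab-separated.
# OAUTH_ACCESS_TOKEN is a placeholder name for an org:admin OAuth access token.
list_workspace_service_accounts() {
  local workspace_id="$1" page="" body
  while :; do
    # Send the page cursor only after the first request.
    if [ -n "$page" ]; then set -- --data-urlencode "page=$page"; else set --; fi
    # 100 is the maximum page size for this endpoint.
    body=$(curl -sS --fail -G \
      "https://api.anthropic.com/v1/organizations/workspaces/$workspace_id/service_accounts" \
      -H 'anthropic-version: 2026-10-21' \
      -H "Authorization: Bearer $OAUTH_ACCESS_TOKEN" \
      --data-urlencode 'limit=100' "$@") || return 1
    printf '%s\n' "$body" | jq -r '.data[] | [.service_account_id, .workspace_role] | @tsv'
    # A null next_page becomes an empty string, which ends the loop.
    page=$(printf '%s\n' "$body" | jq -r '.next_page // empty')
    [ -n "$page" ] || break
  done
}
```

Because of `--fail`, the 400 returned for an archived workspace makes the helper exit with a non-zero status.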

#### Path parameters

- `workspace_id: string`

  ID of the workspace.

#### Query parameters

- `limit: optional number`

  Number of results per page.

  default: 20, minimum: 1, maximum: 100

- `page: optional string`

  Opaque cursor from a previous response's `next_page`.

#### Headers

- `"anthropic-version": optional string`

  The version of the Claude API you want to use.

  Read more about versioning and our version history [here](https://platform.claude.com/docs/en/api/versioning?sdk=http).

- `"anthropic-beta": optional array of AnthropicBeta`

  Optional header to specify the beta version(s) you want to use.

  - `string`

  - `"computer-use-2024-10-22"`

  - `"computer-use-2025-01-24"`

  - `"output-128k-2025-02-19"`

  - `"mcp-client-2025-04-04"`

  - `"mcp-client-2025-11-20"`

  - `"dev-full-thinking-2025-05-14"`

  - `"interleaved-thinking-2025-05-14"`

  - `"code-execution-2025-05-22"`

  - `"context-1m-2025-08-07"`

  - `"context-management-2025-06-27"`

  - `"model-context-window-exceeded-2025-08-26"`

  - `"fast-mode-2026-02-01"`

  - `"output-300k-2026-03-24"`

  - `"user-profiles-2026-03-24"`

  - `"user-profiles-2026-08-18"`

  - `"user-profiles-2026-09-04"`

  - `"advisor-tool-2026-03-01"`

  - `"managed-agents-2026-04-01"`

  - `"dreaming-2026-04-21"`

  - `"thinking-token-count-2026-05-13"`

  - `"server-side-fallback-2026-06-01"`

  - `"server-side-fallback-2026-07-01"`

  - `"fallback-credit-2026-06-01"`

  - `"fallback-credit-2026-07-01"`

  - `"agent-memory-2026-07-22"`

  - `"mid-conversation-tool-changes-2026-07-01"`

  - `"compact-2026-01-12"`

  - `"computer-use-2025-11-24"`

  - `"mcp-tunnels-2026-06-22"`

  - `"structured-outputs-2025-11-13"`

  - `"task-budgets-2026-03-13"`

  - `"thinking-display-updates-2026-08-18"`

  - `"mid-conversation-output-config-2026-07-01"`

  - `"thinking-binding-controls-2026-08-01"`

  - `"mid-conversation-system-clear-at-2026-08-21"`

  - `"compact-2026-09-04"`

  - `"inline-tools-2026-09-15"`

  - `"mcp-client-2026-09-15"`

  - `"ce-plugins-2026-09-01"`

  - `"spend-limit-reads-2026-09-26"`

  - `"telemetry-destinations-2026-08-11"`

  - `"webhooks-2026-10-07"`

  - `"admin-user-sign-out-2026-10-08"`

  - `"message-threads-2026-08-12"`

  - `"analytics-usage-cost-2026-08-24"`

  - `"experimental-claude-tag-2026-10-21"`

  - `"admin-ip-allowlist-2026-10-22"`

  - `"ce-claude-code-managed-settings-2026-10-06"`

  - `"ce-connectors-2026-09-16"`

  - `"ce-project-tags-2026-10-09"`

  - `"efs-2026-10-01"`

  - `"google-managed-data-controls-2026-09-01"`

  - `"mcp-client-2026-11-21"`

  - `"platform-efs-attestation-2026-11-05"`

  - `"resumption-2026-10-08"`

  - `"thinking-display-titles-2026-12-01"`

  - `"user-profiles-billing-2026-10-01"`

#### Returns

- `data: array of BetaServiceAccountWorkspaceMember`

  - `type: "service_account_workspace_member"`

    default: service_account_workspace_member

  - `created_by_actor_id: string or null`

    Tagged ID (`user_...`/`svac_...`) of the actor who created this membership.

  - `implicit: boolean or null`

    `true` when this is the implicit default-workspace membership that every service account has when no explicit membership exists. Implicit memberships have the role `workspace_user` and cannot be removed.

  - `service_account_id: string`

    Tagged service account ID (`svac_...`).

  - `workspace_id: string`

    Tagged workspace ID (`wrkspc_...`).

  - `workspace_role: BetaWorkspaceRole`

    Role of the service account in this workspace. Service accounts cannot hold the `workspace_billing` role.

    - `"workspace_admin"`

    - `"workspace_billing"`

    - `"workspace_developer"`

    - `"workspace_restricted_developer"`

    - `"workspace_user"`

- `next_page: string or null`

  Opaque cursor for the next page, or `null` if there are no more results.

#### Example

```bash
curl https://api.anthropic.com/v1/organizations/workspaces/$WORKSPACE_ID/service_accounts \
    -H 'anthropic-version: 2026-10-21' \
    -H "Authorization: Bearer $ANTHROPIC_API_KEY"
```

##### Response (200)

```json
{
  "data": [
    {
      "created_by_actor_id": "created_by_actor_id",
      "implicit": true,
      "service_account_id": "service_account_id",
      "type": "service_account_workspace_member",
      "workspace_id": "workspace_id",
      "workspace_role": "workspace_admin"
    }
  ],
  "next_page": "next_page"
}
```

### Create Service Account Workspace Member

**POST** `/v1/organizations/workspaces/{workspace_id}/service_accounts`

**Requires an OAuth access token with the `org:admin` scope**, from `ant auth login --scope org:admin` or a workload identity federation rule; Admin API keys are not accepted. See [Manage WIF with the Admin API](https://platform.claude.com/docs/en/manage-claude/wif-admin-api?sdk=http).

Add a service account to a workspace with the given `workspace_role`.

The role determines what the service account can do in the workspace and
which workspace-scoped permissions it can be granted when authenticating
through federation. Every service account is already an implicit
`workspace_user` member of the default workspace; adding it explicitly
assigns a chosen role. If the service account is already an explicit
member of the workspace, its `workspace_role` is replaced with the
value supplied here. Archived workspaces return 400. Requests to add an
archived service account are rejected.
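
A minimal sketch of using this call both to add a service account and to change its role. The function name `set_service_account_role` and the variable `OAUTH_ACCESS_TOKEN` are hypothetical.

```bash
# Hypothetical helper. Arguments: workspace id, service account id, role.
# OAUTH_ACCESS_TOKEN is a placeholder name for an org:admin OAuth access token.
set_service_account_role() {
  # Service accounts cannot hold the workspace_billing role.
  if [ "$3" = workspace_billing ]; then
    echo "service accounts cannot hold workspace_billing" >&2
    return 2
  fi
  # The request body identifies the account as service_account_id.
  curl -sS --fail \
    "https://api.anthropic.com/v1/organizations/workspaces/$1/service_accounts" \
    -H 'Content-Type: application/json' \
    -H 'anthropic-version: 2026-10-21' \
    -H "Authorization: Bearer $OAUTH_ACCESS_TOKEN" \
    -d "{\"service_account_id\": \"$2\", \"workspace_role\": \"$3\"}"
}
```

Calling it again for an existing explicit member with a different role replaces that member's `workspace_role`.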

#### Path parameters

- `workspace_id: string`

  ID of the workspace.

#### Headers

- `"anthropic-version": optional string`

  The version of the Claude API you want to use.

  Read more about versioning and our version history [here](https://platform.claude.com/docs/en/api/versioning?sdk=http).

- `"anthropic-beta": optional array of AnthropicBeta`

  Optional header to specify the beta version(s) you want to use.

  - `string`

  - `"computer-use-2024-10-22"`

  - `"computer-use-2025-01-24"`

  - `"output-128k-2025-02-19"`

  - `"mcp-client-2025-04-04"`

  - `"mcp-client-2025-11-20"`

  - `"dev-full-thinking-2025-05-14"`

  - `"interleaved-thinking-2025-05-14"`

  - `"code-execution-2025-05-22"`

  - `"context-1m-2025-08-07"`

  - `"context-management-2025-06-27"`

  - `"model-context-window-exceeded-2025-08-26"`

  - `"fast-mode-2026-02-01"`

  - `"output-300k-2026-03-24"`

  - `"user-profiles-2026-03-24"`

  - `"user-profiles-2026-08-18"`

  - `"user-profiles-2026-09-04"`

  - `"advisor-tool-2026-03-01"`

  - `"managed-agents-2026-04-01"`

  - `"dreaming-2026-04-21"`

  - `"thinking-token-count-2026-05-13"`

  - `"server-side-fallback-2026-06-01"`

  - `"server-side-fallback-2026-07-01"`

  - `"fallback-credit-2026-06-01"`

  - `"fallback-credit-2026-07-01"`

  - `"agent-memory-2026-07-22"`

  - `"mid-conversation-tool-changes-2026-07-01"`

  - `"compact-2026-01-12"`

  - `"computer-use-2025-11-24"`

  - `"mcp-tunnels-2026-06-22"`

  - `"structured-outputs-2025-11-13"`

  - `"task-budgets-2026-03-13"`

  - `"thinking-display-updates-2026-08-18"`

  - `"mid-conversation-output-config-2026-07-01"`

  - `"thinking-binding-controls-2026-08-01"`

  - `"mid-conversation-system-clear-at-2026-08-21"`

  - `"compact-2026-09-04"`

  - `"inline-tools-2026-09-15"`

  - `"mcp-client-2026-09-15"`

  - `"ce-plugins-2026-09-01"`

  - `"spend-limit-reads-2026-09-26"`

  - `"telemetry-destinations-2026-08-11"`

  - `"webhooks-2026-10-07"`

  - `"admin-user-sign-out-2026-10-08"`

  - `"message-threads-2026-08-12"`

  - `"analytics-usage-cost-2026-08-24"`

  - `"experimental-claude-tag-2026-10-21"`

  - `"admin-ip-allowlist-2026-10-22"`

  - `"ce-claude-code-managed-settings-2026-10-06"`

  - `"ce-connectors-2026-09-16"`

  - `"ce-project-tags-2026-10-09"`

  - `"efs-2026-10-01"`

  - `"google-managed-data-controls-2026-09-01"`

  - `"mcp-client-2026-11-21"`

  - `"platform-efs-attestation-2026-11-05"`

  - `"resumption-2026-10-08"`

  - `"thinking-display-titles-2026-12-01"`

  - `"user-profiles-billing-2026-10-01"`

#### Body parameters

- `service_account_id: string`

  Tagged service account ID to add.

- `workspace_role: BetaNoBillingWorkspaceRole`

  Role to assign to the service account in this workspace.

  - `"workspace_admin"`

  - `"workspace_developer"`

  - `"workspace_restricted_developer"`

  - `"workspace_user"`

#### Returns

- `BetaServiceAccountWorkspaceMember object`

  - `type: "service_account_workspace_member"`

    default: service_account_workspace_member

  - `created_by_actor_id: string or null`

    Tagged ID (`user_...`/`svac_...`) of the actor who created this membership.

  - `implicit: boolean or null`

    True when this is the implicit default-workspace membership every service account has when no explicit membership exists. Implicit memberships have role `workspace_user` and cannot be removed.

  - `service_account_id: string`

    Tagged service account ID (`svac_...`).

  - `workspace_id: string`

    Tagged workspace ID (`wrkspc_...`).

  - `workspace_role: BetaWorkspaceRole`

    Role of the service account in this workspace. Service accounts cannot hold the `workspace_billing` role.

    - `"workspace_admin"`

    - `"workspace_billing"`

    - `"workspace_developer"`

    - `"workspace_restricted_developer"`

    - `"workspace_user"`

#### Errors

Any method can also return the general [HTTP errors](https://platform.claude.com/docs/en/api/errors?sdk=http).

Each code below is the value of `error.details.error_code` in the response body.

- `sandbox_egress_restricted` (HTTP status 403)

  The request came from a Claude sandbox with restricted network access, and such sandboxes are not allowed to make this request. Send it from outside the sandbox, or from a sandbox with unrestricted network access.
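
A script may want to tell this error apart from other 403 responses, since it calls for sending the request from a different environment. This is a minimal sketch; the function name `is_sandbox_block` is hypothetical, and the `sed` extraction assumes `error_code` appears only once in the body. A JSON parser would be more robust in production.

```bash
# Hypothetical name: is_sandbox_block.
# Usage: is_sandbox_block HTTP_STATUS RESPONSE_BODY
# Succeeds only for a 403 whose error code is sandbox_egress_restricted.
is_sandbox_block() {
  [ "$1" = 403 ] || return 1

  # Assumption: "error_code" occurs once, under error.details.
  # Newlines are removed so the pattern also matches pretty-printed JSON.
  error_code=$(printf '%s' "$2" | tr -d '\n' |
    sed -n 's/.*"error_code"[[:space:]]*:[[:space:]]*"\([^"]*\)".*/\1/p')

  [ "$error_code" = sandbox_egress_restricted ]
}
```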

#### Example

```bash
curl https://api.anthropic.com/v1/organizations/workspaces/$WORKSPACE_ID/service_accounts \
    -H 'Content-Type: application/json' \
    -H 'anthropic-version: 2026-10-21' \
    -H "Authorization: Bearer $ANTHROPIC_API_KEY" \
    -d '{
          "service_account_id": "svac_01SDCCSbTxrXDpWc1phhtcfK",
          "workspace_role": "workspace_admin"
        }'
```

##### Response (200)

```json
{
  "created_by_actor_id": "created_by_actor_id",
  "implicit": true,
  "service_account_id": "service_account_id",
  "type": "service_account_workspace_member",
  "workspace_id": "workspace_id",
  "workspace_role": "workspace_admin"
}
```

### Get Service Account Workspace Member

**GET** `/v1/organizations/workspaces/{workspace_id}/service_accounts/{service_account_id}`

**Requires an OAuth access token with the `org:admin` scope**, from `ant auth login --scope org:admin` or a workload identity federation rule; Admin API keys are not accepted. See [Manage WIF with the Admin API](https://platform.claude.com/docs/en/manage-claude/wif-admin-api?sdk=http).

Retrieve a service account's membership in a workspace.

Returns the membership record, including the service account's
`workspace_role` in this workspace. For the default workspace, the
response is the implicit (`implicit: true`) membership when no explicit
membership exists; otherwise it is the explicit membership with its
assigned role. Requests for archived workspaces return 400, and requests
for archived service accounts return 404.
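
The status code and the `implicit` field together indicate what kind of membership a service account has. This is a minimal sketch; `membership_kind` and `OAUTH_ACCESS_TOKEN` (assumed to hold an `org:admin` OAuth access token) are hypothetical names, and treating `implicit: null` as explicit is an assumption.

```bash
# Hypothetical names: membership_kind, OAUTH_ACCESS_TOKEN (an org:admin OAuth token).
# Usage: membership_kind WORKSPACE_ID SERVICE_ACCOUNT_ID
# Prints implicit, explicit, or not_found.
membership_kind() {
  # -w appends the HTTP status code on its own line after the body.
  resp=$(curl "https://api.anthropic.com/v1/organizations/workspaces/$1/service_accounts/$2" \
      -sS -w '\n%{http_code}' \
      -H 'anthropic-version: 2026-10-21' \
      -H "Authorization: Bearer $OAUTH_ACCESS_TOKEN") || return 1
  code=$(printf '%s\n' "$resp" | tail -n 1)

  case "$code" in
    200)
      # Assumption: any value other than true (false or null) means explicit.
      if printf '%s\n' "$resp" | grep -Eq '"implicit"[[:space:]]*:[[:space:]]*true'; then
        echo implicit
      else
        echo explicit
      fi
      ;;
    404) echo not_found ;;  # Returned for an archived service account.
    *) echo "unexpected status: $code" >&2; return 1 ;;
  esac
}
```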

#### Path parameters

- `workspace_id: string`

  ID of the workspace.

- `service_account_id: string`

  ID of the service account.

#### Headers

- `"anthropic-version": optional string`

  The version of the Claude API you want to use.

  Read more about versioning and our version history [here](https://platform.claude.com/docs/en/api/versioning?sdk=http).

- `"anthropic-beta": optional array of AnthropicBeta`

  Optional header to specify the beta version(s) you want to use.

  - `string`

  - `"computer-use-2024-10-22"`

  - `"computer-use-2025-01-24"`

  - `"output-128k-2025-02-19"`

  - `"mcp-client-2025-04-04"`

  - `"mcp-client-2025-11-20"`

  - `"dev-full-thinking-2025-05-14"`

  - `"interleaved-thinking-2025-05-14"`

  - `"code-execution-2025-05-22"`

  - `"context-1m-2025-08-07"`

  - `"context-management-2025-06-27"`

  - `"model-context-window-exceeded-2025-08-26"`

  - `"fast-mode-2026-02-01"`

  - `"output-300k-2026-03-24"`

  - `"user-profiles-2026-03-24"`

  - `"user-profiles-2026-08-18"`

  - `"user-profiles-2026-09-04"`

  - `"advisor-tool-2026-03-01"`

  - `"managed-agents-2026-04-01"`

  - `"dreaming-2026-04-21"`

  - `"thinking-token-count-2026-05-13"`

  - `"server-side-fallback-2026-06-01"`

  - `"server-side-fallback-2026-07-01"`

  - `"fallback-credit-2026-06-01"`

  - `"fallback-credit-2026-07-01"`

  - `"agent-memory-2026-07-22"`

  - `"mid-conversation-tool-changes-2026-07-01"`

  - `"compact-2026-01-12"`

  - `"computer-use-2025-11-24"`

  - `"mcp-tunnels-2026-06-22"`

  - `"structured-outputs-2025-11-13"`

  - `"task-budgets-2026-03-13"`

  - `"thinking-display-updates-2026-08-18"`

  - `"mid-conversation-output-config-2026-07-01"`

  - `"thinking-binding-controls-2026-08-01"`

  - `"mid-conversation-system-clear-at-2026-08-21"`

  - `"compact-2026-09-04"`

  - `"inline-tools-2026-09-15"`

  - `"mcp-client-2026-09-15"`

  - `"ce-plugins-2026-09-01"`

  - `"spend-limit-reads-2026-09-26"`

  - `"telemetry-destinations-2026-08-11"`

  - `"webhooks-2026-10-07"`

  - `"admin-user-sign-out-2026-10-08"`

  - `"message-threads-2026-08-12"`

  - `"analytics-usage-cost-2026-08-24"`

  - `"experimental-claude-tag-2026-10-21"`

  - `"admin-ip-allowlist-2026-10-22"`

  - `"ce-claude-code-managed-settings-2026-10-06"`

  - `"ce-connectors-2026-09-16"`

  - `"ce-project-tags-2026-10-09"`

  - `"efs-2026-10-01"`

  - `"google-managed-data-controls-2026-09-01"`

  - `"mcp-client-2026-11-21"`

  - `"platform-efs-attestation-2026-11-05"`

  - `"resumption-2026-10-08"`

  - `"thinking-display-titles-2026-12-01"`

  - `"user-profiles-billing-2026-10-01"`

#### Returns

- `BetaServiceAccountWorkspaceMember object`

  - `type: "service_account_workspace_member"`

    default: service_account_workspace_member

  - `created_by_actor_id: string or null`

    Tagged ID (`user_...`/`svac_...`) of the actor who created this membership.

  - `implicit: boolean or null`

    True when this is the implicit default-workspace membership every service account has when no explicit membership exists. Implicit memberships have role `workspace_user` and cannot be removed.

  - `service_account_id: string`

    Tagged service account ID (`svac_...`).

  - `workspace_id: string`

    Tagged workspace ID (`wrkspc_...`).

  - `workspace_role: BetaWorkspaceRole`

    Role of the service account in this workspace. Service accounts cannot hold the `workspace_billing` role.

    - `"workspace_admin"`

    - `"workspace_billing"`

    - `"workspace_developer"`

    - `"workspace_restricted_developer"`

    - `"workspace_user"`

#### Example

```bash
curl https://api.anthropic.com/v1/organizations/workspaces/$WORKSPACE_ID/service_accounts/$SERVICE_ACCOUNT_ID \
    -H 'anthropic-version: 2026-10-21' \
    -H "Authorization: Bearer $ANTHROPIC_API_KEY"
```

##### Response (200)

```json
{
  "created_by_actor_id": "created_by_actor_id",
  "implicit": true,
  "service_account_id": "service_account_id",
  "type": "service_account_workspace_member",
  "workspace_id": "workspace_id",
  "workspace_role": "workspace_admin"
}
```

### Update Service Account Workspace Member

**POST** `/v1/organizations/workspaces/{workspace_id}/service_accounts/{service_account_id}`

**Requires an OAuth access token with the `org:admin` scope**, from `ant auth login --scope org:admin` or a workload identity federation rule; Admin API keys are not accepted. See [Manage WIF with the Admin API](https://platform.claude.com/docs/en/manage-claude/wif-admin-api?sdk=http).

Change a service account's role in a workspace.

The new `workspace_role` replaces the current one. Only explicit
memberships can be updated; to set a role on the implicit
default-workspace membership, add the service account explicitly with
`POST /v1/organizations/workspaces/{workspace_id}/service_accounts`.
Requests for archived workspaces return 400, and requests to update an
archived service account are rejected.
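
Since only explicit memberships can be updated, a script can read the membership first and choose the endpoint accordingly. This is a minimal sketch; `set_sa_role` and `OAUTH_ACCESS_TOKEN` (assumed to hold an `org:admin` OAuth access token) are hypothetical names.

```bash
# Hypothetical names: set_sa_role, OAUTH_ACCESS_TOKEN (an org:admin OAuth token).
# Usage: set_sa_role WORKSPACE_ID SERVICE_ACCOUNT_ID ROLE
set_sa_role() {
  base="https://api.anthropic.com/v1/organizations/workspaces/$1/service_accounts"

  # Read the current membership; stop if the lookup returns an HTTP error.
  member=$(curl "$base/$2" -sS --fail \
      -H 'anthropic-version: 2026-10-21' \
      -H "Authorization: Bearer $OAUTH_ACCESS_TOKEN") || return 1

  if printf '%s\n' "$member" | grep -Eq '"implicit"[[:space:]]*:[[:space:]]*true'; then
    # Implicit membership: add the service account explicitly with the role.
    url="$base"
    payload="{\"service_account_id\": \"$2\", \"workspace_role\": \"$3\"}"
  else
    # Explicit membership: update the role in place.
    url="$base/$2"
    payload="{\"workspace_role\": \"$3\"}"
  fi

  curl "$url" -sS --fail \
      -H 'Content-Type: application/json' \
      -H 'anthropic-version: 2026-10-21' \
      -H "Authorization: Bearer $OAUTH_ACCESS_TOKEN" \
      -d "$payload"
}
```

Always calling the create endpoint would also set the role, but it would add the service account to a workspace it does not belong to. Reading first avoids that.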

#### Path parameters

- `workspace_id: string`

  ID of the workspace.

- `service_account_id: string`

  ID of the service account.

#### Headers

- `"anthropic-version": optional string`

  The version of the Claude API you want to use.

  Read more about versioning and our version history [here](https://platform.claude.com/docs/en/api/versioning?sdk=http).

- `"anthropic-beta": optional array of AnthropicBeta`

  Optional header to specify the beta version(s) you want to use.

  - `string`

  - `"computer-use-2024-10-22"`

  - `"computer-use-2025-01-24"`

  - `"output-128k-2025-02-19"`

  - `"mcp-client-2025-04-04"`

  - `"mcp-client-2025-11-20"`

  - `"dev-full-thinking-2025-05-14"`

  - `"interleaved-thinking-2025-05-14"`

  - `"code-execution-2025-05-22"`

  - `"context-1m-2025-08-07"`

  - `"context-management-2025-06-27"`

  - `"model-context-window-exceeded-2025-08-26"`

  - `"fast-mode-2026-02-01"`

  - `"output-300k-2026-03-24"`

  - `"user-profiles-2026-03-24"`

  - `"user-profiles-2026-08-18"`

  - `"user-profiles-2026-09-04"`

  - `"advisor-tool-2026-03-01"`

  - `"managed-agents-2026-04-01"`

  - `"dreaming-2026-04-21"`

  - `"thinking-token-count-2026-05-13"`

  - `"server-side-fallback-2026-06-01"`

  - `"server-side-fallback-2026-07-01"`

  - `"fallback-credit-2026-06-01"`

  - `"fallback-credit-2026-07-01"`

  - `"agent-memory-2026-07-22"`

  - `"mid-conversation-tool-changes-2026-07-01"`

  - `"compact-2026-01-12"`

  - `"computer-use-2025-11-24"`

  - `"mcp-tunnels-2026-06-22"`

  - `"structured-outputs-2025-11-13"`

  - `"task-budgets-2026-03-13"`

  - `"thinking-display-updates-2026-08-18"`

  - `"mid-conversation-output-config-2026-07-01"`

  - `"thinking-binding-controls-2026-08-01"`

  - `"mid-conversation-system-clear-at-2026-08-21"`

  - `"compact-2026-09-04"`

  - `"inline-tools-2026-09-15"`

  - `"mcp-client-2026-09-15"`

  - `"ce-plugins-2026-09-01"`

  - `"spend-limit-reads-2026-09-26"`

  - `"telemetry-destinations-2026-08-11"`

  - `"webhooks-2026-10-07"`

  - `"admin-user-sign-out-2026-10-08"`

  - `"message-threads-2026-08-12"`

  - `"analytics-usage-cost-2026-08-24"`

  - `"experimental-claude-tag-2026-10-21"`

  - `"admin-ip-allowlist-2026-10-22"`

  - `"ce-claude-code-managed-settings-2026-10-06"`

  - `"ce-connectors-2026-09-16"`

  - `"ce-project-tags-2026-10-09"`

  - `"efs-2026-10-01"`

  - `"google-managed-data-controls-2026-09-01"`

  - `"mcp-client-2026-11-21"`

  - `"platform-efs-attestation-2026-11-05"`

  - `"resumption-2026-10-08"`

  - `"thinking-display-titles-2026-12-01"`

  - `"user-profiles-billing-2026-10-01"`

#### Body parameters

- `workspace_role: BetaNoBillingWorkspaceRole`

  New role for the service account in this workspace.

  - `"workspace_admin"`

  - `"workspace_developer"`

  - `"workspace_restricted_developer"`

  - `"workspace_user"`

#### Returns

- `BetaServiceAccountWorkspaceMember object`

  - `type: "service_account_workspace_member"`

    default: service_account_workspace_member

  - `created_by_actor_id: string or null`

    Tagged ID (`user_...`/`svac_...`) of the actor who created this membership.

  - `implicit: boolean or null`

    True when this is the implicit default-workspace membership every service account has when no explicit membership exists. Implicit memberships have role `workspace_user` and cannot be removed.

  - `service_account_id: string`

    Tagged service account ID (`svac_...`).

  - `workspace_id: string`

    Tagged workspace ID (`wrkspc_...`).

  - `workspace_role: BetaWorkspaceRole`

    Role of the service account in this workspace. Service accounts cannot hold the `workspace_billing` role.

    - `"workspace_admin"`

    - `"workspace_billing"`

    - `"workspace_developer"`

    - `"workspace_restricted_developer"`

    - `"workspace_user"`

#### Errors

Any method can also return the general [HTTP errors](https://platform.claude.com/docs/en/api/errors?sdk=http).

Each code below is the value of `error.details.error_code` in the response body.

- `sandbox_egress_restricted` (HTTP status 403)

  The request came from a Claude sandbox with restricted network access, and such sandboxes are not allowed to make this request. Send it from outside the sandbox, or from a sandbox with unrestricted network access.

#### Example

```bash
curl https://api.anthropic.com/v1/organizations/workspaces/$WORKSPACE_ID/service_accounts/$SERVICE_ACCOUNT_ID \
    -H 'Content-Type: application/json' \
    -H 'anthropic-version: 2026-10-21' \
    -H "Authorization: Bearer $ANTHROPIC_API_KEY" \
    -d '{
          "workspace_role": "workspace_admin"
        }'
```

##### Response (200)

```json
{
  "created_by_actor_id": "created_by_actor_id",
  "implicit": true,
  "service_account_id": "service_account_id",
  "type": "service_account_workspace_member",
  "workspace_id": "workspace_id",
  "workspace_role": "workspace_admin"
}
```

### Delete Service Account Workspace Member

**DELETE** `/v1/organizations/workspaces/{workspace_id}/service_accounts/{service_account_id}`

**Requires an OAuth access token with the `org:admin` scope**, from `ant auth login --scope org:admin` or a workload identity federation rule; Admin API keys are not accepted. See [Manage WIF with the Admin API](https://platform.claude.com/docs/en/manage-claude/wif-admin-api?sdk=http).

Remove a service account from a workspace.

Removal is idempotent: the request returns 200 even if the membership was
already removed. Deleting the implicit default-workspace membership returns
200 but is a no-op, so the membership persists. Deleting an explicit
default-workspace membership reverts the service account to the implicit
`workspace_user` membership. Requests for archived workspaces return 400.

#### Path parameters

- `workspace_id: string`

  ID of the workspace.

- `service_account_id: string`

  ID of the service account.

#### Headers

- `"anthropic-version": optional string`

  The version of the Claude API you want to use.

  Read more about versioning and our version history [here](https://platform.claude.com/docs/en/api/versioning?sdk=http).

- `"anthropic-beta": optional array of AnthropicBeta`

  Optional header to specify the beta version(s) you want to use.

  - `string`

  - `"computer-use-2024-10-22"`

  - `"computer-use-2025-01-24"`

  - `"output-128k-2025-02-19"`

  - `"mcp-client-2025-04-04"`

  - `"mcp-client-2025-11-20"`

  - `"dev-full-thinking-2025-05-14"`

  - `"interleaved-thinking-2025-05-14"`

  - `"code-execution-2025-05-22"`

  - `"context-1m-2025-08-07"`

  - `"context-management-2025-06-27"`

  - `"model-context-window-exceeded-2025-08-26"`

  - `"fast-mode-2026-02-01"`

  - `"output-300k-2026-03-24"`

  - `"user-profiles-2026-03-24"`

  - `"user-profiles-2026-08-18"`

  - `"user-profiles-2026-09-04"`

  - `"advisor-tool-2026-03-01"`

  - `"managed-agents-2026-04-01"`

  - `"dreaming-2026-04-21"`

  - `"thinking-token-count-2026-05-13"`

  - `"server-side-fallback-2026-06-01"`

  - `"server-side-fallback-2026-07-01"`

  - `"fallback-credit-2026-06-01"`

  - `"fallback-credit-2026-07-01"`

  - `"agent-memory-2026-07-22"`

  - `"mid-conversation-tool-changes-2026-07-01"`

  - `"compact-2026-01-12"`

  - `"computer-use-2025-11-24"`

  - `"mcp-tunnels-2026-06-22"`

  - `"structured-outputs-2025-11-13"`

  - `"task-budgets-2026-03-13"`

  - `"thinking-display-updates-2026-08-18"`

  - `"mid-conversation-output-config-2026-07-01"`

  - `"thinking-binding-controls-2026-08-01"`

  - `"mid-conversation-system-clear-at-2026-08-21"`

  - `"compact-2026-09-04"`

  - `"inline-tools-2026-09-15"`

  - `"mcp-client-2026-09-15"`

  - `"ce-plugins-2026-09-01"`

  - `"spend-limit-reads-2026-09-26"`

  - `"telemetry-destinations-2026-08-11"`

  - `"webhooks-2026-10-07"`

  - `"admin-user-sign-out-2026-10-08"`

  - `"message-threads-2026-08-12"`

  - `"analytics-usage-cost-2026-08-24"`

  - `"experimental-claude-tag-2026-10-21"`

  - `"admin-ip-allowlist-2026-10-22"`

  - `"ce-claude-code-managed-settings-2026-10-06"`

  - `"ce-connectors-2026-09-16"`

  - `"ce-project-tags-2026-10-09"`

  - `"efs-2026-10-01"`

  - `"google-managed-data-controls-2026-09-01"`

  - `"mcp-client-2026-11-21"`

  - `"platform-efs-attestation-2026-11-05"`

  - `"resumption-2026-10-08"`

  - `"thinking-display-titles-2026-12-01"`

  - `"user-profiles-billing-2026-10-01"`

#### Returns

- `type: "service_account_workspace_member_deleted"`

  default: service_account_workspace_member_deleted

- `service_account_id: string`

  Tagged service account ID (`svac_...`) named in the delete request. Removal is idempotent; see the endpoint description for the implicit-membership no-op.

- `workspace_id: string`

  Tagged workspace ID (`wrkspc_...`) named in the delete request.

#### Errors

Any method can also return the general [HTTP errors](https://platform.claude.com/docs/en/api/errors?sdk=http).

Each code below is the value of `error.details.error_code` in the response body.

- `sandbox_egress_restricted` (HTTP status 403)

  The request came from a Claude sandbox with restricted network access, and such sandboxes are not allowed to make this request. Send it from outside the sandbox, or from a sandbox with unrestricted network access.

#### Example

```bash
curl https://api.anthropic.com/v1/organizations/workspaces/$WORKSPACE_ID/service_accounts/$SERVICE_ACCOUNT_ID \
    -X DELETE \
    -H 'anthropic-version: 2026-10-21' \
    -H "Authorization: Bearer $ANTHROPIC_API_KEY"
```

##### Response (200)

```json
{
  "service_account_id": "service_account_id",
  "type": "service_account_workspace_member_deleted",
  "workspace_id": "workspace_id"
}
```

## Organization › Rate Limits

### List Organization Rate Limits

**GET** `/v1/organizations/rate_limits`

List Messages API rate limits for your organization.

Each entry corresponds to one rate-limit group (either a model family
or an API-surface category such as the Message Batches API or the web
search tool) and contains the set of limiter values that apply to it.

When `limit` is omitted, every matching entry is returned in a single
page; when `limit` truncates the result, follow `next_page` to fetch
the remaining entries.
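
The cursor loop can be sketched as follows: each non-null `next_page` is passed back as the `page` query parameter until the cursor is `null`. The function name `list_rate_limits` is hypothetical, and the `sed` extraction assumes the cursor contains no escaped quotes.

```bash
# Hypothetical name: list_rate_limits.
# Usage: list_rate_limits PAGE_SIZE
# Prints the response body of every page in order.
list_rate_limits() {
  limit="$1"
  set --  # The positional parameters hold the extra curl arguments; none on page one.

  while :; do
    # -G sends the --data-urlencode values as query parameters on a GET request.
    body=$(curl https://api.anthropic.com/v1/organizations/rate_limits \
        -sS --fail -G --data-urlencode "limit=$limit" "$@" \
        -H 'anthropic-version: 2026-10-21' \
        -H "Authorization: Bearer $ANTHROPIC_API_KEY") || return 1
    printf '%s\n' "$body"

    # Matches only a quoted cursor, so null yields an empty string.
    # Assumption: the cursor contains no escaped quotes.
    page=$(printf '%s' "$body" | tr -d '\n' |
      sed -n 's/.*"next_page"[[:space:]]*:[[:space:]]*"\([^"]*\)".*/\1/p')
    [ -n "$page" ] || break

    set -- --data-urlencode "page=$page"
  done
}
```

For example, `list_rate_limits 100` requests up to 100 entries per page. The cursor is URL-encoded rather than interpolated into the URL because it is opaque and may contain reserved characters.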

#### Query parameters

- `group_type: optional "batch" or "files" or "model_group" or 3 more`

  Filter by group type.

  - `"batch"`

  - `"files"`

  - `"model_group"`

  - `"skills"`

  - `"token_count"`

  - `"web_search"`

- `limit: optional number`

  Maximum number of items to return per page. Ranges from `1` to `1000`.

  When omitted, every remaining entry is returned in a single page and `next_page` is `null`.

  minimum: 1, maximum: 1000

- `model: optional string`

  Filter to the single entry containing this model. Accepts full model names and aliases. Returns 404 if the model is not found or has no rate limits for this organization.

- `page: optional string`

  Opaque cursor from a previous response's `next_page`.
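
The `model` filter makes it possible to look up the limits for one model without scanning every entry. This is a minimal sketch that treats the documented 404 as a distinct outcome; the function name `rate_limit_for_model` and its exit code `3` are hypothetical choices.

```bash
# Hypothetical name: rate_limit_for_model.
# Usage: rate_limit_for_model MODEL_NAME_OR_ALIAS
rate_limit_for_model() {
  # -G sends model as a query parameter; -w appends the status code on its own line.
  resp=$(curl https://api.anthropic.com/v1/organizations/rate_limits \
      -sS -G --data-urlencode "model=$1" -w '\n%{http_code}' \
      -H 'anthropic-version: 2026-10-21' \
      -H "Authorization: Bearer $ANTHROPIC_API_KEY") || return 1
  code=$(printf '%s\n' "$resp" | tail -n 1)

  case "$code" in
    200) printf '%s\n' "$resp" | sed '$d' ;;  # Print the body without the status line.
    404) echo "model not found or has no rate limits: $1" >&2; return 3 ;;  # Arbitrary exit code.
    *) echo "unexpected status: $code" >&2; return 1 ;;
  esac
}
```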

#### Headers

- `"anthropic-version": optional string`

  The version of the Claude API you want to use.

  Read more about versioning and our version history [here](https://platform.claude.com/docs/en/api/versioning?sdk=http).

#### Returns

- `data: array of BetaOrganizationRateLimit`

  Rate-limit entries for the organization, one per group.

  - `type: "rate_limit"`

    Object type. Always `rate_limit` for organization rate-limit entries.

    default: rate_limit

  - `id: string`

    Identifier of this rate-limit entry. It is stable within the organization and differs between organizations; the group's own identifier is `group.id`. Pass this entry's `id` as `rate_limit_id` to set a workspace's overrides for this group.

  - `group: BetaOrganizationRateLimitModelGroup or BetaOrganizationRateLimitBatchGroup or BetaOrganizationRateLimitTokenCountGroup or 3 more`

    The rate-limit group this entry's limits apply to.

    - `BetaOrganizationRateLimitModelGroup object`

      - `type: "model_group"`

        Always `model_group`: a family of models.

        default: model_group

      - `id: string`

        Opaque identifier of the rate-limit group (for example, `rlg_01VPTCmyiu5ZLsWkcxYG2pY8`). It is the same in every organization and never changes, unlike the entry's own identifier, which differs per organization.

      - `display_name: string`

        Human-readable name of the model group (for example, `Claude Sonnet 4.x`). For display only; it may change.

    - `BetaOrganizationRateLimitBatchGroup object`

      - `type: "batch"`

        Always `batch`: the Message Batches API.

        default: batch

      - `id: string`

        Opaque identifier of the rate-limit group (for example, `rlg_01VPTCmyiu5ZLsWkcxYG2pY8`). It is the same in every organization and never changes, unlike the entry's own identifier, which differs per organization.

    - `BetaOrganizationRateLimitTokenCountGroup object`

      - `type: "token_count"`

        Always `token_count`: the Token Count API.

        default: token_count

      - `id: string`

        Opaque identifier of the rate-limit group (for example, `rlg_01VPTCmyiu5ZLsWkcxYG2pY8`). It is the same in every organization and never changes, unlike the entry's own identifier, which differs per organization.

    - `BetaOrganizationRateLimitFilesGroup object`

      - `type: "files"`

        Always `files`: the Files API.

        default: files

      - `id: string`

        Opaque identifier of the rate-limit group (for example, `rlg_01VPTCmyiu5ZLsWkcxYG2pY8`). It is the same in every organization and never changes, unlike the entry's own identifier, which differs per organization.

    - `BetaOrganizationRateLimitSkillsGroup object`

      - `type: "skills"`

        Always `skills`: the Skills API.

        default: skills

      - `id: string`

        Opaque identifier of the rate-limit group (for example, `rlg_01VPTCmyiu5ZLsWkcxYG2pY8`). It is the same in every organization and never changes, unlike the entry's own identifier, which differs per organization.

    - `BetaOrganizationRateLimitWebSearchGroup object`

      - `type: "web_search"`

        Always `web_search`: the Messages API web search tool.

        default: web_search

      - `id: string`

        Opaque identifier of the rate-limit group (for example, `rlg_01VPTCmyiu5ZLsWkcxYG2pY8`). It is the same in every organization and never changes, unlike the entry's own identifier, which differs per organization.

  - `limits: array of BetaOrganizationRateLimitValue`

    The limiter values that apply to this group.

    - `type: string`

      The limiter type (for example, `requests_per_minute` or `input_tokens_per_minute_cache_aware`).

    - `value: number`

      The configured limit value for this limiter type.

  - `models: array of string or null`

    Model names this entry's limits apply to, including aliases. `null` when `group.type` is not `"model_group"`. The list covers the models your organization has access to, so it can differ between organizations.

- `next_page: string or null`

  Opaque cursor for the next page of results, or `null` when no entries remain beyond this response.

#### Example

```bash
curl https://api.anthropic.com/v1/organizations/rate_limits \
    -H 'anthropic-version: 2026-10-21' \
    -H "Authorization: Bearer $ANTHROPIC_API_KEY"
```

##### Response (200)

```json
{
  "data": [
    {
      "id": "id",
      "group": {
        "id": "id",
        "display_name": "display_name",
        "type": "model_group"
      },
      "limits": [
        {
          "type": "type",
          "value": 0
        }
      ],
      "models": [
        "string"
      ],
      "type": "rate_limit"
    }
  ],
  "next_page": "next_page"
}
```

#### Example (Claude Platform on AWS)

```bash
curl https://aws-external-anthropic.$AWS_REGION.api.aws/v1/organizations/rate_limits \
    -H 'anthropic-version: 2026-10-21' \
    --aws-sigv4 "aws:amz:$AWS_REGION:aws-external-anthropic" \
    --user "$AWS_ACCESS_KEY_ID:$AWS_SECRET_ACCESS_KEY" \
    -H "x-amz-security-token: $AWS_SESSION_TOKEN" \
    -H "anthropic-workspace-id: $ANTHROPIC_AWS_WORKSPACE_ID"
```

#### Example (Google Cloud, Anthropic managed)

```bash
curl https://claude.googleapis.com/v1/projects/$ANTHROPIC_GOOGLE_CLOUD_PROJECT/locations/global/claudeOrganization/invoke/v1/organizations/rate_limits \
    -H 'anthropic-version: 2026-10-21' \
    -H "Authorization: Bearer $(gcloud auth application-default print-access-token)"
```

## Organization › Compliance Settings

### Get Compliance Settings

**GET** `/v1/organizations/compliance_settings`

Retrieve your organization's Compliance Settings.

Compliance Settings is a singleton resource: there is exactly one per
organization, addressed without an identifier. The `state` field reflects
whether the Compliance API is enabled. For an organization with a parent
organization, `state` is `enabled` if the Compliance API is turned on for
that organization itself; otherwise it is the state inherited from the
parent's configuration.

#### Headers

- `"anthropic-version": optional string`

  The version of the Claude API you want to use.

  Read more about versioning and our version history [here](https://platform.claude.com/docs/en/api/versioning?sdk=http).

- `"anthropic-beta": optional array of AnthropicBeta`

  Optional. Send `efs-2026-10-01` in this header to use this endpoint's beta features: additional parameters, accepted values and response fields.

  - `string`

  - `"computer-use-2024-10-22"`

  - `"computer-use-2025-01-24"`

  - `"output-128k-2025-02-19"`

  - `"mcp-client-2025-04-04"`

  - `"mcp-client-2025-11-20"`

  - `"dev-full-thinking-2025-05-14"`

  - `"interleaved-thinking-2025-05-14"`

  - `"code-execution-2025-05-22"`

  - `"context-1m-2025-08-07"`

  - `"context-management-2025-06-27"`

  - `"model-context-window-exceeded-2025-08-26"`

  - `"fast-mode-2026-02-01"`

  - `"output-300k-2026-03-24"`

  - `"user-profiles-2026-03-24"`

  - `"user-profiles-2026-08-18"`

  - `"user-profiles-2026-09-04"`

  - `"advisor-tool-2026-03-01"`

  - `"managed-agents-2026-04-01"`

  - `"dreaming-2026-04-21"`

  - `"thinking-token-count-2026-05-13"`

  - `"server-side-fallback-2026-06-01"`

  - `"server-side-fallback-2026-07-01"`

  - `"fallback-credit-2026-06-01"`

  - `"fallback-credit-2026-07-01"`

  - `"agent-memory-2026-07-22"`

  - `"mid-conversation-tool-changes-2026-07-01"`

  - `"compact-2026-01-12"`

  - `"computer-use-2025-11-24"`

  - `"mcp-tunnels-2026-06-22"`

  - `"structured-outputs-2025-11-13"`

  - `"task-budgets-2026-03-13"`

  - `"thinking-display-updates-2026-08-18"`

  - `"mid-conversation-output-config-2026-07-01"`

  - `"thinking-binding-controls-2026-08-01"`

  - `"mid-conversation-system-clear-at-2026-08-21"`

  - `"compact-2026-09-04"`

  - `"inline-tools-2026-09-15"`

  - `"mcp-client-2026-09-15"`

  - `"ce-plugins-2026-09-01"`

  - `"spend-limit-reads-2026-09-26"`

  - `"telemetry-destinations-2026-08-11"`

  - `"webhooks-2026-10-07"`

  - `"admin-user-sign-out-2026-10-08"`

  - `"message-threads-2026-08-12"`

  - `"analytics-usage-cost-2026-08-24"`

  - `"experimental-claude-tag-2026-10-21"`

  - `"admin-ip-allowlist-2026-10-22"`

  - `"ce-claude-code-managed-settings-2026-10-06"`

  - `"ce-connectors-2026-09-16"`

  - `"ce-project-tags-2026-10-09"`

  - `"efs-2026-10-01"`

  - `"google-managed-data-controls-2026-09-01"`

  - `"mcp-client-2026-11-21"`

  - `"platform-efs-attestation-2026-11-05"`

  - `"resumption-2026-10-08"`

  - `"thinking-display-titles-2026-12-01"`

  - `"user-profiles-billing-2026-10-01"`

#### Returns

- `BetaComplianceSettings object`

  - `type: "compliance_settings"`

    default: compliance_settings

  - `state: BetaComplianceSettingsState`

    Whether the Compliance API is enabled for this organization.

    - `BetaComplianceSettingsStateEnabled object`

      - `type: "enabled"`

        default: enabled

    - `BetaComplianceSettingsStateDisabled object`

      - `type: "disabled"`

        default: disabled

  - `access_transparency: optional BetaAccessTransparency`

    Read-only. Whether Access Transparency is on for the organization. Returned only when the request sends the `anthropic-beta: efs-2026-10-01` header and Access Transparency is available to the organization; otherwise omitted. If the status can't be read, getting Compliance Settings returns an error. An update still saves in that case, but its response reports `disabled` regardless of the real status, so get the settings again to check it.

    - `type: "disabled" or "enabled"`

      - `"disabled"`

      - `"enabled"`
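
Because `access_transparency` can be omitted even when the beta header is sent, a script should distinguish "omitted" from `disabled`. This is a minimal sketch; the function name `compliance_summary` is hypothetical, and the `sed` patterns assume `type` is the first key in each nested object.

```bash
# Hypothetical name: compliance_summary.
# Prints the Compliance API state and the Access Transparency status.
compliance_summary() {
  body=$(curl https://api.anthropic.com/v1/organizations/compliance_settings \
      -sS --fail \
      -H 'anthropic-version: 2026-10-21' \
      -H 'anthropic-beta: efs-2026-10-01' \
      -H "Authorization: Bearer $ANTHROPIC_API_KEY") || return 1

  # Strip whitespace so the patterns match compact and pretty-printed JSON alike.
  flat=$(printf '%s' "$body" | tr -d ' \t\r\n')

  # Assumption: "type" is the first key in each nested object.
  state=$(printf '%s\n' "$flat" | sed -n 's/.*"state":{"type":"\([a-z]*\)".*/\1/p')
  access=$(printf '%s\n' "$flat" | sed -n 's/.*"access_transparency":{"type":"\([a-z]*\)".*/\1/p')

  # An empty match means the field was not in the response.
  echo "state=$state access_transparency=${access:-omitted}"
}
```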

#### Example

```bash
curl https://api.anthropic.com/v1/organizations/compliance_settings \
    -H 'anthropic-version: 2026-10-21' \
    -H 'anthropic-beta: efs-2026-10-01' \
    -H "Authorization: Bearer $ANTHROPIC_API_KEY"
```

##### Response (200)

```json
{
  "state": {
    "type": "enabled"
  },
  "type": "compliance_settings",
  "access_transparency": {
    "type": "disabled"
  }
}
```

#### Example (Claude Platform on AWS)

```bash
curl https://aws-external-anthropic.$AWS_REGION.api.aws/v1/organizations/compliance_settings \
    -H 'anthropic-version: 2026-10-21' \
    --aws-sigv4 "aws:amz:$AWS_REGION:aws-external-anthropic" \
    --user "$AWS_ACCESS_KEY_ID:$AWS_SECRET_ACCESS_KEY" \
    -H "x-amz-security-token: $AWS_SESSION_TOKEN" \
    -H "anthropic-workspace-id: $ANTHROPIC_AWS_WORKSPACE_ID"
```

### Update Compliance Settings

**POST** `/v1/organizations/compliance_settings`

Update your organization's Compliance Settings.

Setting `state` to `enabled` turns on the Compliance API and begins
capturing organization activity events. Setting it to `disabled` turns
both off. Access Transparency events are an exception: they are still
captured while the Compliance API is disabled, and the Compliance API
activity feed returns them once it is enabled again. `state` reflects
whether the Compliance API is enabled.

A request that sets `state` to its current value succeeds and leaves the
resource unchanged. Automated provisioning never disables compliance
settings.

A `disabled` request that would turn the Compliance API off can be refused
with a 400 error (`error_code` `compliance_api_in_use`) if the organization
has a feature that requires it. The error message says which feature.
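
A minimal sketch of a disable call that separates this refusal from other failures. The function name `disable_compliance_api`, its messages, and its exit codes are hypothetical, and matching the error code with `grep` is a simplification of parsing `error.details.error_code`.

```bash
# Hypothetical helper: exits 0 on success, 2 if refused, 1 on any other failure.
disable_compliance_api() {
  # -w appends the HTTP status on its own line after the response body.
  response=$(curl -sS -w '\n%{http_code}' \
      https://api.anthropic.com/v1/organizations/compliance_settings \
      -H 'Content-Type: application/json' \
      -H 'anthropic-version: 2026-10-21' \
      -H "Authorization: Bearer $ANTHROPIC_API_KEY" \
      -d '{"state": {"type": "disabled"}}') || return 1
  http_status=$(printf '%s\n' "$response" | tail -n 1)
  body=$(printf '%s\n' "$response" | sed '$d')

  if [ "$http_status" = 200 ]; then
    echo 'Compliance API disabled'
  elif [ "$http_status" = 400 ] &&
      printf '%s' "$body" | grep -q '"compliance_api_in_use"'; then
    # The error message in the body names the feature that blocks the change.
    printf 'Refused: %s\n' "$body" >&2
    return 2
  else
    printf 'Unexpected HTTP %s: %s\n' "$http_status" "$body" >&2
    return 1
  fi
}
```

Calling `disable_compliance_api` when the API is already disabled should also succeed, since setting `state` to its current value leaves the resource unchanged.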

#### Headers

- `"anthropic-version": optional string`

  The version of the Claude API you want to use.

  Read more about versioning and our version history [here](https://platform.claude.com/docs/en/api/versioning?sdk=http).

- `"anthropic-beta": optional array of AnthropicBeta`

  Optional. Send `efs-2026-10-01` in this header to use this endpoint's beta features: additional parameters, accepted values and response fields.

  - `string`

  - `"computer-use-2024-10-22"`

  - `"computer-use-2025-01-24"`

  - `"output-128k-2025-02-19"`

  - `"mcp-client-2025-04-04"`

  - `"mcp-client-2025-11-20"`

  - `"dev-full-thinking-2025-05-14"`

  - `"interleaved-thinking-2025-05-14"`

  - `"code-execution-2025-05-22"`

  - `"context-1m-2025-08-07"`

  - `"context-management-2025-06-27"`

  - `"model-context-window-exceeded-2025-08-26"`

  - `"fast-mode-2026-02-01"`

  - `"output-300k-2026-03-24"`

  - `"user-profiles-2026-03-24"`

  - `"user-profiles-2026-08-18"`

  - `"user-profiles-2026-09-04"`

  - `"advisor-tool-2026-03-01"`

  - `"managed-agents-2026-04-01"`

  - `"dreaming-2026-04-21"`

  - `"thinking-token-count-2026-05-13"`

  - `"server-side-fallback-2026-06-01"`

  - `"server-side-fallback-2026-07-01"`

  - `"fallback-credit-2026-06-01"`

  - `"fallback-credit-2026-07-01"`

  - `"agent-memory-2026-07-22"`

  - `"mid-conversation-tool-changes-2026-07-01"`

  - `"compact-2026-01-12"`

  - `"computer-use-2025-11-24"`

  - `"mcp-tunnels-2026-06-22"`

  - `"structured-outputs-2025-11-13"`

  - `"task-budgets-2026-03-13"`

  - `"thinking-display-updates-2026-08-18"`

  - `"mid-conversation-output-config-2026-07-01"`

  - `"thinking-binding-controls-2026-08-01"`

  - `"mid-conversation-system-clear-at-2026-08-21"`

  - `"compact-2026-09-04"`

  - `"inline-tools-2026-09-15"`

  - `"mcp-client-2026-09-15"`

  - `"ce-plugins-2026-09-01"`

  - `"spend-limit-reads-2026-09-26"`

  - `"telemetry-destinations-2026-08-11"`

  - `"webhooks-2026-10-07"`

  - `"admin-user-sign-out-2026-10-08"`

  - `"message-threads-2026-08-12"`

  - `"analytics-usage-cost-2026-08-24"`

  - `"experimental-claude-tag-2026-10-21"`

  - `"admin-ip-allowlist-2026-10-22"`

  - `"ce-claude-code-managed-settings-2026-10-06"`

  - `"ce-connectors-2026-09-16"`

  - `"ce-project-tags-2026-10-09"`

  - `"efs-2026-10-01"`

  - `"google-managed-data-controls-2026-09-01"`

  - `"mcp-client-2026-11-21"`

  - `"platform-efs-attestation-2026-11-05"`

  - `"resumption-2026-10-08"`

  - `"thinking-display-titles-2026-12-01"`

  - `"user-profiles-billing-2026-10-01"`

#### Body parameters

- `state: BetaComplianceSettingsStateParam`

  Desired state. Accepts the string shorthand `"enabled"` or `"disabled"` in place of the object form; the response always returns the canonical object form.

  - `BetaComplianceSettingsStateEnabledParam object`

    - `type: "enabled"`

  - `BetaComplianceSettingsStateDisabledParam object`

    - `type: "disabled"`
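
As a short illustration of the string shorthand for `state`, the sketch below sends `{"state": "enabled"}` or `{"state": "disabled"}` instead of the object form. The function name `set_compliance_state` is hypothetical.

```bash
# Hypothetical helper: set the state with the string shorthand.
set_compliance_state() {
  # Accept only the two documented values before building the JSON body.
  case "$1" in
    enabled|disabled) ;;
    *) echo 'usage: set_compliance_state enabled|disabled' >&2; return 2 ;;
  esac
  curl -sS https://api.anthropic.com/v1/organizations/compliance_settings \
      -H 'Content-Type: application/json' \
      -H 'anthropic-version: 2026-10-21' \
      -H "Authorization: Bearer $ANTHROPIC_API_KEY" \
      -d "{\"state\": \"$1\"}"
}
```

After `set_compliance_state enabled`, read the result from `state.type`, because the response uses the object form.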

#### Returns

- `BetaComplianceSettings object`

  - `type: "compliance_settings"`

    default: compliance_settings

  - `state: BetaComplianceSettingsState`

    Whether the Compliance API is enabled for this organization.

    - `BetaComplianceSettingsStateEnabled object`

      - `type: "enabled"`

        default: enabled

    - `BetaComplianceSettingsStateDisabled object`

      - `type: "disabled"`

        default: disabled

  - `access_transparency: optional BetaAccessTransparency`

    Read-only. Whether Access Transparency is on for the organization. Returned only when the request sends the `anthropic-beta: efs-2026-10-01` header and Access Transparency is available to the organization; otherwise omitted. If the status can't be read, getting Compliance Settings returns an error. An update still saves in that case, but its response reports `disabled` regardless of the real status, so get the settings again to confirm it.

    - `type: "disabled" or "enabled"`

      - `"disabled"`

      - `"enabled"`
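
Because an update response can report `access_transparency` as `disabled` when the status could not be read, one cautious pattern is to discard that value and read it back with a GET. This is a sketch: `update_and_read_transparency` and the `omitted` output are hypothetical, and the `sed` extraction assumes `type` is the first key in the object.

```bash
# Hypothetical helper: update `state`, then print the Access Transparency status.
update_and_read_transparency() {
  url=https://api.anthropic.com/v1/organizations/compliance_settings
  # Save the new state and discard the update response.
  curl -sS --fail "$url" \
      -H 'Content-Type: application/json' \
      -H 'anthropic-version: 2026-10-21' \
      -H "Authorization: Bearer $ANTHROPIC_API_KEY" \
      -d "{\"state\": {\"type\": \"$1\"}}" > /dev/null || return 1
  # The GET returns an error if the status can't be read; --fail surfaces it.
  settings=$(curl -sS --fail "$url" \
      -H 'anthropic-version: 2026-10-21' \
      -H 'anthropic-beta: efs-2026-10-01' \
      -H "Authorization: Bearer $ANTHROPIC_API_KEY") || return 1
  # Assumption: "type" is the first key inside access_transparency.
  value=$(printf '%s' "$settings" | tr -d '[:space:]' |
      sed -n 's/.*"access_transparency":{"type":"\([a-z]*\)".*/\1/p')
  # An empty match means the field was left out of the response.
  echo "${value:-omitted}"
}
```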

#### Errors

Any method can also return the general [HTTP errors](https://platform.claude.com/docs/en/api/errors?sdk=http).

Each code below is the value of `error.details.error_code` in the response body.

- `compliance_api_in_use` (HTTP status 400)

  The Compliance API can't be disabled because the organization has a feature that requires it. The error message says which feature. For help, contact Anthropic support.

- `sandbox_egress_restricted` (HTTP status 403)

  The request came from a Claude sandbox with restricted network access, which is not allowed to make this request. Send it from outside the sandbox, or from a sandbox with unrestricted network access.

#### Example

```bash
curl https://api.anthropic.com/v1/organizations/compliance_settings \
    -H 'Content-Type: application/json' \
    -H 'anthropic-version: 2026-10-21' \
    -H 'anthropic-beta: efs-2026-10-01' \
    -H "Authorization: Bearer $ANTHROPIC_API_KEY" \
    -d '{
          "state": {
            "type": "enabled"
          }
        }'
```

##### Response (200)

```json
{
  "state": {
    "type": "enabled"
  },
  "type": "compliance_settings",
  "access_transparency": {
    "type": "disabled"
  }
}
```

#### Example (Claude Platform on AWS)

```bash
curl https://aws-external-anthropic.$AWS_REGION.api.aws/v1/organizations/compliance_settings \
    -H 'Content-Type: application/json' \
    -H 'anthropic-version: 2026-10-21' \
    --aws-sigv4 "aws:amz:$AWS_REGION:aws-external-anthropic" \
    --user "$AWS_ACCESS_KEY_ID:$AWS_SECRET_ACCESS_KEY" \
    -H "x-amz-security-token: $AWS_SESSION_TOKEN" \
    -H "anthropic-workspace-id: $ANTHROPIC_AWS_WORKSPACE_ID" \
    -d '{
          "state": {
            "type": "enabled"
          }
        }'
```

## Organization › IP Allowlist

### Get IP Allowlist

**GET** `/v1/organizations/ip_allowlist`

Retrieve the organization's IP allowlist and whether it is enforced.

**Accepted credentials:** in a Claude Enterprise organization, an organization-level Admin API key with the `read:ip_allowlist`, `write:ip_allowlist` or `read:org_audit` scope. In a Claude Console organization, an Admin API key, an OAuth access token with the `org:admin` scope, or a personal key or service account key that isn't scoped to a workspace and whose linked account has the admin role.

While the list is enforced and holds a range, a request from an address outside it returns `403`.

Every request must include the beta header `anthropic-beta: admin-ip-allowlist-2026-10-22`. A request without it, or from an organization not enabled for this beta, returns `404`. The IP Allowlist API is in beta and is available to Claude Enterprise and Claude Console organizations. It is not available to organizations managed through a cloud provider.
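
The status codes described above can serve as a quick access check before scripting against the list. In this sketch, `check_ip_allowlist_access` and its messages are hypothetical, and a `403` can have causes other than the caller's address.

```bash
# Hypothetical helper: report whether this caller can read the allowlist.
check_ip_allowlist_access() {
  # Discard the body and keep only the HTTP status code.
  http_status=$(curl -sS -o /dev/null -w '%{http_code}' \
      https://api.anthropic.com/v1/organizations/ip_allowlist \
      -H 'anthropic-version: 2026-10-21' \
      -H 'anthropic-beta: admin-ip-allowlist-2026-10-22' \
      -H "Authorization: Bearer $ANTHROPIC_API_KEY") || return 1
  case "$http_status" in
    200) echo 'readable' ;;
    403) echo 'forbidden: check the source address and error_code' ;;
    # This request sends the beta header, so enablement is the likely cause.
    404) echo 'not found: the organization may not be enabled for this beta' ;;
    *) echo "unexpected HTTP $http_status" ;;
  esac
}
```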

#### Headers

- `"anthropic-version": optional string`

  The version of the Claude API you want to use.

  Read more about versioning and our version history [here](https://platform.claude.com/docs/en/api/versioning?sdk=http).

- `"anthropic-beta": array of AnthropicBeta`

  This endpoint is in beta: requests must send `admin-ip-allowlist-2026-10-22` in this header.

  - `string`

  - `"computer-use-2024-10-22"`

  - `"computer-use-2025-01-24"`

  - `"output-128k-2025-02-19"`

  - `"mcp-client-2025-04-04"`

  - `"mcp-client-2025-11-20"`

  - `"dev-full-thinking-2025-05-14"`

  - `"interleaved-thinking-2025-05-14"`

  - `"code-execution-2025-05-22"`

  - `"context-1m-2025-08-07"`

  - `"context-management-2025-06-27"`

  - `"model-context-window-exceeded-2025-08-26"`

  - `"fast-mode-2026-02-01"`

  - `"output-300k-2026-03-24"`

  - `"user-profiles-2026-03-24"`

  - `"user-profiles-2026-08-18"`

  - `"user-profiles-2026-09-04"`

  - `"advisor-tool-2026-03-01"`

  - `"managed-agents-2026-04-01"`

  - `"dreaming-2026-04-21"`

  - `"thinking-token-count-2026-05-13"`

  - `"server-side-fallback-2026-06-01"`

  - `"server-side-fallback-2026-07-01"`

  - `"fallback-credit-2026-06-01"`

  - `"fallback-credit-2026-07-01"`

  - `"agent-memory-2026-07-22"`

  - `"mid-conversation-tool-changes-2026-07-01"`

  - `"compact-2026-01-12"`

  - `"computer-use-2025-11-24"`

  - `"mcp-tunnels-2026-06-22"`

  - `"structured-outputs-2025-11-13"`

  - `"task-budgets-2026-03-13"`

  - `"thinking-display-updates-2026-08-18"`

  - `"mid-conversation-output-config-2026-07-01"`

  - `"thinking-binding-controls-2026-08-01"`

  - `"mid-conversation-system-clear-at-2026-08-21"`

  - `"compact-2026-09-04"`

  - `"inline-tools-2026-09-15"`

  - `"mcp-client-2026-09-15"`

  - `"ce-plugins-2026-09-01"`

  - `"spend-limit-reads-2026-09-26"`

  - `"telemetry-destinations-2026-08-11"`

  - `"webhooks-2026-10-07"`

  - `"admin-user-sign-out-2026-10-08"`

  - `"message-threads-2026-08-12"`

  - `"analytics-usage-cost-2026-08-24"`

  - `"experimental-claude-tag-2026-10-21"`

  - `"admin-ip-allowlist-2026-10-22"`

  - `"ce-claude-code-managed-settings-2026-10-06"`

  - `"ce-connectors-2026-09-16"`

  - `"ce-project-tags-2026-10-09"`

  - `"efs-2026-10-01"`

  - `"google-managed-data-controls-2026-09-01"`

  - `"mcp-client-2026-11-21"`

  - `"platform-efs-attestation-2026-11-05"`

  - `"resumption-2026-10-08"`

  - `"thinking-display-titles-2026-12-01"`

  - `"user-profiles-billing-2026-10-01"`

#### Returns

- `BetaIPAllowlist object`

  The organization's IP allowlist.

  - `type: "ip_allowlist"`

    default: ip_allowlist

  - `enforcement: BetaIPAllowlistEnforcement`

    Whether the list is enforced. Read-only: turn enforcement on or off in the organization's settings.

    - `BetaIPAllowlistEnforcementEnabled object`

      The organization's allowlist is enforced.

      - `type: "enabled"`

        default: enabled

      - `admin_access: BetaIPAllowlistAdminAccess`

        Whether people who manage the list may open its settings page from an address outside it, where that page is available. This does not exempt API keys.

        - `BetaIPAllowlistAdminAccessAnyAddress object`

          People who manage the list may open its settings page from any address.

          - `type: "any_address"`

            default: any_address

        - `BetaIPAllowlistAdminAccessListedAddressesOnly object`

          People who manage the list must open its settings page from a listed address.

          - `type: "listed_addresses_only"`

            default: listed_addresses_only

    - `BetaIPAllowlistEnforcementDisabled object`

      The organization's allowlist is not enforced.

      - `type: "disabled"`

        default: disabled

  - `ip_ranges: array of string`

    The allowed ranges in CIDR notation, sorted as text rather than numerically.

  - `ip_ranges_version: string`

    An opaque version of `ip_ranges`. Send it with a replace request so that the request cannot overwrite a change made since this read.

#### Errors

Any method can also return the general [HTTP errors](https://platform.claude.com/docs/en/api/errors?sdk=http).

Each code below is the value of `error.details.error_code` in the response body.

- `organization_type_not_supported` (HTTP status 400)

  The endpoint does not support the organization's type. Each endpoint's description says which organization types it supports.

- `ip_not_in_allowed_range` (HTTP status 403)

  The organization's IP allowlist is enforced, and the request came from an address outside it or from an unknown address.

- `sandbox_egress_restricted` (HTTP status 403)

  The request came from a Claude sandbox with restricted network access, which is not allowed to make this request. Send it from outside the sandbox, or from a sandbox with unrestricted network access.

#### Example

```bash
curl https://api.anthropic.com/v1/organizations/ip_allowlist \
    -H 'anthropic-version: 2026-10-21' \
    -H 'anthropic-beta: admin-ip-allowlist-2026-10-22' \
    -H "Authorization: Bearer $ANTHROPIC_API_KEY"
```

##### Response (200)

```json
{
  "enforcement": {
    "admin_access": {
      "type": "any_address"
    },
    "type": "enabled"
  },
  "ip_ranges": [
    "192.0.2.0/24",
    "2001:db8::/48"
  ],
  "ip_ranges_version": "308c1d686d21b8f5ba8ad995ce27a5c68ffb2278b0979e6446406b4fdb02a5ae",
  "type": "ip_allowlist"
}
```

### Replace IP Allowlist

**POST** `/v1/organizations/ip_allowlist`

Replace the organization's IP allowlist with a new list, in one atomic write. Ranges the request leaves out are removed. This does not turn enforcement on or off.

Send the `ip_ranges_version` from the read the change is based on. If the list has changed since then and the request would change it, the request returns `409` with the error code `ip_allowlist_version_mismatch`: read the list again, reapply your change to it, and send the new version.
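
This read, modify, and write cycle can be sketched as a loop that appends one range. The name `add_ip_range`, the three attempts, and the two-second pause are assumptions, and the `sed` extraction stands in for a real JSON parser such as `jq`.

```bash
# Hypothetical helper: append one range, rereading the list after a 409.
add_ip_range() {
  url=https://api.anthropic.com/v1/organizations/ip_allowlist
  for attempt in 1 2 3; do  # assumption: three attempts
    current=$(curl -sS --fail "$url" \
        -H 'anthropic-version: 2026-10-21' \
        -H 'anthropic-beta: admin-ip-allowlist-2026-10-22' \
        -H "Authorization: Bearer $ANTHROPIC_API_KEY") || return 1
    compact=$(printf '%s' "$current" | tr -d '[:space:]')
    # Stop if the list is missing: a replace removes every range it leaves out.
    case "$compact" in
      *'"ip_ranges":['*) ;;
      *) echo 'could not read ip_ranges' >&2; return 1 ;;
    esac
    ranges=$(printf '%s' "$compact" | sed -n 's/.*"ip_ranges":\[\([^]]*\)\].*/\1/p')
    version=$(printf '%s' "$compact" |
        sed -n 's/.*"ip_ranges_version":"\([^"]*\)".*/\1/p')
    # Send the existing ranges plus the new one, tied to the version just read.
    http_status=$(curl -sS -o /dev/null -w '%{http_code}' "$url" \
        -H 'Content-Type: application/json' \
        -H 'anthropic-version: 2026-10-21' \
        -H 'anthropic-beta: admin-ip-allowlist-2026-10-22' \
        -H "Authorization: Bearer $ANTHROPIC_API_KEY" \
        -d "{\"ip_ranges\": [${ranges:+$ranges,}\"$1\"], \"ip_ranges_version\": \"$version\"}") ||
        return 1
    case "$http_status" in
      200) echo "added $1"; return 0 ;;
      409) sleep 2 ;;  # nothing was saved, so read again and reapply
      *) echo "HTTP $http_status on attempt $attempt" >&2; return 1 ;;
    esac
  done
  echo 'gave up after repeated conflicts' >&2
  return 1
}
```

For example, `add_ip_range 198.51.100.0/24` rebuilds the request body from a fresh read on every attempt, so it keeps ranges that someone else added in the meantime.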

While the list is enforced, it cannot be empty and must include the address the request comes from. Only that address is checked, so a replace can shut out your other systems. A change normally applies within about 15 minutes and can take longer. Until then, a removed range can still be accepted and an added one refused, so wait before you move traffic to a new range.
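
Since only the caller's address is checked, it can help to test your other systems' addresses against the new list before sending it. A minimal sketch, assuming IPv4 only and a `/prefix` on every range; all function names and addresses are hypothetical.

```bash
# Hypothetical helper: convert a dotted IPv4 address to an integer.
ipv4_to_int() {
  IFS=. read -r a b c d <<EOF
$1
EOF
  echo $(( (a << 24) | (b << 16) | (c << 8) | d ))
}

# Hypothetical helper: succeed if address $1 lies inside CIDR range $2.
ipv4_in_cidr() {
  prefix=${2#*/}
  mask=$(( (0xFFFFFFFF << (32 - prefix)) & 0xFFFFFFFF ))
  addr_int=$(ipv4_to_int "$1")
  range_int=$(ipv4_to_int "${2%/*}")
  # Both sides share the same network bits when the address is in the range.
  [ $(( addr_int & mask )) -eq $(( range_int & mask )) ]
}

# Hypothetical helper: print each address that no range in $1 covers.
find_locked_out() {
  ranges=$1
  shift
  for addr in "$@"; do
    covered=no
    for range in $ranges; do  # unquoted on purpose: split on spaces
      if ipv4_in_cidr "$addr" "$range"; then covered=yes; break; fi
    done
    [ "$covered" = yes ] || echo "$addr"
  done
}

# 198.51.100.0/25 ends at .127, so this prints 198.51.100.200
find_locked_out '192.0.2.0/24 198.51.100.0/25' 192.0.2.10 198.51.100.200
```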

A request cannot grow the list past 1,000 ranges, and a new range can be no broader than `/8` in IPv4 or `/32` in IPv6. One request can add and remove up to 450 ranges in total, so make a larger change over several requests.
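
These limits can be checked locally before any request is sent. The sketch below assumes the current and desired lists are in two files, one normalized range per line; both function names are hypothetical.

```bash
# Hypothetical helper: succeed if a new range is broader than /8 (IPv4) or /32 (IPv6).
range_too_broad() {
  case "$1" in
    *:*/*) [ "${1#*/}" -lt 32 ] ;;
    */*) [ "${1#*/}" -lt 8 ] ;;
    *) return 1 ;;  # a single address has no prefix to check
  esac
}

# Hypothetical helper: count additions plus removals between files $1 and $2.
plan_allowlist_change() {
  # Lines found in only one file are the ranges being added or removed.
  changes=$( { sort -u "$1"; sort -u "$2"; } | sort | uniq -u | wc -l)
  changes=$((changes))  # drop any padding that wc adds
  # Round up: each request can carry at most 450 changes.
  echo "$changes changes, at least $(( (changes + 449) / 450 )) request(s)"
}
```

Swapping 256 ranges for 256 different ones counts as 512 changes, which needs at least two requests. Each intermediate request has to satisfy the same rules as the final one.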

An SDK can retry a request automatically, so you can receive an error even though an earlier attempt already saved the change. Wait a few seconds and read the list before you retry.
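
One way to check after an error is to look for the range you tried to add. This sketch assumes the range is passed in its normalized form; the name `range_was_saved` and the five-second wait are assumptions.

```bash
# Hypothetical helper: exits 0 if the range is listed, 1 if not, 2 if the read fails.
range_was_saved() {
  sleep 5  # assumption: "a few seconds"
  current=$(curl -sS --fail https://api.anthropic.com/v1/organizations/ip_allowlist \
      -H 'anthropic-version: 2026-10-21' \
      -H 'anthropic-beta: admin-ip-allowlist-2026-10-22' \
      -H "Authorization: Bearer $ANTHROPIC_API_KEY") || return 2
  # Match the quoted string so 192.0.2.0/2 does not match 192.0.2.0/24.
  printf '%s' "$current" | grep -qF "\"$1\""
}
```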

**Accepted credentials:** in a Claude Enterprise organization, an organization-level Admin API key with the `write:ip_allowlist` scope. In a Claude Console organization, an Admin API key, an OAuth access token with the `org:admin` scope, or a personal key or service account key that isn't scoped to a workspace and whose linked account has the admin role.

While the list is enforced and holds a range, a request from an address outside it returns `403`.

Every request must include the beta header `anthropic-beta: admin-ip-allowlist-2026-10-22`. A request without it, or from an organization not enabled for this beta, returns `404`. The IP Allowlist API is in beta and is available to Claude Enterprise and Claude Console organizations. It is not available to organizations managed through a cloud provider.

#### Headers

- `"anthropic-version": optional string`

  The version of the Claude API you want to use.

  Read more about versioning and our version history [here](https://platform.claude.com/docs/en/api/versioning?sdk=http).

- `"anthropic-beta": array of AnthropicBeta`

  This endpoint is in beta: requests must send `admin-ip-allowlist-2026-10-22` in this header.

  - `string`

  - `"computer-use-2024-10-22"`

  - `"computer-use-2025-01-24"`

  - `"output-128k-2025-02-19"`

  - `"mcp-client-2025-04-04"`

  - `"mcp-client-2025-11-20"`

  - `"dev-full-thinking-2025-05-14"`

  - `"interleaved-thinking-2025-05-14"`

  - `"code-execution-2025-05-22"`

  - `"context-1m-2025-08-07"`

  - `"context-management-2025-06-27"`

  - `"model-context-window-exceeded-2025-08-26"`

  - `"fast-mode-2026-02-01"`

  - `"output-300k-2026-03-24"`

  - `"user-profiles-2026-03-24"`

  - `"user-profiles-2026-08-18"`

  - `"user-profiles-2026-09-04"`

  - `"advisor-tool-2026-03-01"`

  - `"managed-agents-2026-04-01"`

  - `"dreaming-2026-04-21"`

  - `"thinking-token-count-2026-05-13"`

  - `"server-side-fallback-2026-06-01"`

  - `"server-side-fallback-2026-07-01"`

  - `"fallback-credit-2026-06-01"`

  - `"fallback-credit-2026-07-01"`

  - `"agent-memory-2026-07-22"`

  - `"mid-conversation-tool-changes-2026-07-01"`

  - `"compact-2026-01-12"`

  - `"computer-use-2025-11-24"`

  - `"mcp-tunnels-2026-06-22"`

  - `"structured-outputs-2025-11-13"`

  - `"task-budgets-2026-03-13"`

  - `"thinking-display-updates-2026-08-18"`

  - `"mid-conversation-output-config-2026-07-01"`

  - `"thinking-binding-controls-2026-08-01"`

  - `"mid-conversation-system-clear-at-2026-08-21"`

  - `"compact-2026-09-04"`

  - `"inline-tools-2026-09-15"`

  - `"mcp-client-2026-09-15"`

  - `"ce-plugins-2026-09-01"`

  - `"spend-limit-reads-2026-09-26"`

  - `"telemetry-destinations-2026-08-11"`

  - `"webhooks-2026-10-07"`

  - `"admin-user-sign-out-2026-10-08"`

  - `"message-threads-2026-08-12"`

  - `"analytics-usage-cost-2026-08-24"`

  - `"experimental-claude-tag-2026-10-21"`

  - `"admin-ip-allowlist-2026-10-22"`

  - `"ce-claude-code-managed-settings-2026-10-06"`

  - `"ce-connectors-2026-09-16"`

  - `"ce-project-tags-2026-10-09"`

  - `"efs-2026-10-01"`

  - `"google-managed-data-controls-2026-09-01"`

  - `"mcp-client-2026-11-21"`

  - `"platform-efs-attestation-2026-11-05"`

  - `"resumption-2026-10-08"`

  - `"thinking-display-titles-2026-12-01"`

  - `"user-profiles-billing-2026-10-01"`

#### Body parameters

- `ip_ranges: array of string`

  Every range the list should hold, each an IPv4 or IPv6 range in CIDR notation or a single address. The response returns each range in a normalized form, so `10.0.0.5/24` becomes `10.0.0.0/24`.

  maxItems: 5000

- `ip_ranges_version: string`

  The `ip_ranges_version` from the read or replace this change is based on.
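
The normalization described for `ip_ranges` amounts to clearing the host bits, so two different strings can name the same network. A minimal IPv4-only sketch of that idea follows; `normalize_ipv4_cidr` is hypothetical and is not the API's own implementation.

```bash
# Hypothetical helper: clear the host bits of an IPv4 CIDR range.
normalize_ipv4_cidr() {
  prefix=${1#*/}
  IFS=. read -r a b c d <<EOF
${1%/*}
EOF
  mask=$(( (0xFFFFFFFF << (32 - prefix)) & 0xFFFFFFFF ))
  addr=$(( (a << 24) | (b << 16) | (c << 8) | d ))
  net=$(( addr & mask ))
  echo "$(( net >> 24 )).$(( (net >> 16) & 255 )).$(( (net >> 8) & 255 )).$(( net & 255 ))/$prefix"
}

normalize_ipv4_cidr 10.0.0.5/24  # prints 10.0.0.0/24

# List networks that appear more than once; prints 10.0.0.0/24
printf '%s\n' 10.0.0.5/24 10.0.0.9/24 192.0.2.0/24 |
  while read -r range; do normalize_ipv4_cidr "$range"; done | sort | uniq -d
```

Removing such repeats before sending the list should avoid an `ip_allowlist_duplicate_range` error.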

#### Returns

- `BetaIPAllowlist object`

  The organization's IP allowlist.

  - `type: "ip_allowlist"`

    default: ip_allowlist

  - `enforcement: BetaIPAllowlistEnforcement`

    Whether the list is enforced. Read-only: turn enforcement on or off in the organization's settings.

    - `BetaIPAllowlistEnforcementEnabled object`

      The organization's allowlist is enforced.

      - `type: "enabled"`

        default: enabled

      - `admin_access: BetaIPAllowlistAdminAccess`

        Whether people who manage the list may open its settings page from an address outside it, where that page is available. This does not exempt API keys.

        - `BetaIPAllowlistAdminAccessAnyAddress object`

          People who manage the list may open its settings page from any address.

          - `type: "any_address"`

            default: any_address

        - `BetaIPAllowlistAdminAccessListedAddressesOnly object`

          People who manage the list must open its settings page from a listed address.

          - `type: "listed_addresses_only"`

            default: listed_addresses_only

    - `BetaIPAllowlistEnforcementDisabled object`

      The organization's allowlist is not enforced.

      - `type: "disabled"`

        default: disabled

  - `ip_ranges: array of string`

    The allowed ranges in CIDR notation, sorted as text rather than numerically.

  - `ip_ranges_version: string`

    An opaque version of `ip_ranges`. Send it with a replace request so that the request cannot overwrite a change made since this read.

#### Errors

Any method can also return the general [HTTP errors](https://platform.claude.com/docs/en/api/errors?sdk=http).

Each code below is the value of `error.details.error_code` in the response body.

- `ip_allowlist_cannot_remove_last_range` (HTTP status 400)

  The list cannot be empty while it is enforced. Add a range, or turn enforcement off first.

- `ip_allowlist_duplicate_range` (HTTP status 400)

  Two elements of `ip_ranges` are the same network.

- `ip_allowlist_range_too_broad` (HTTP status 400)

  A range the request adds is broader than `/8` in IPv4 or `/32` in IPv6.

- `ip_allowlist_too_many_changes` (HTTP status 400)

  The request adds and removes more than 450 ranges in total. Make the change over several requests.

- `ip_allowlist_too_many_ranges` (HTTP status 400)

  The list would grow past its limit of 1,000 ranges.

- `ip_allowlist_would_lock_out` (HTTP status 400)

  The list is enforced, and the new list leaves out the address the request came from.

- `organization_type_not_supported` (HTTP status 400)

  The endpoint does not support the organization's type. Each endpoint's description says which organization types it supports.

- `ip_allowlist_changes_disabled` (HTTP status 403)

  Anthropic sets this organization's IP allowlist, so only Anthropic support can change it.

- `ip_not_in_allowed_range` (HTTP status 403)

  The organization's IP allowlist is enforced, and the request came from an address outside it or from an unknown address.

- `sandbox_egress_restricted` (HTTP status 403)

  The request came from a Claude sandbox with restricted network access, which is not allowed to make this request. Send it from outside the sandbox, or from a sandbox with unrestricted network access.

- `ip_allowlist_busy` (HTTP status 409)

  Other changes to the organization were in progress, so nothing was saved. Repeat the request.

- `ip_allowlist_version_mismatch` (HTTP status 409)

  The list has changed since `ip_ranges_version` was read, so nothing was saved. Read the list again.
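
The codes above call for different follow-up actions, so a client may want to branch on `error_code` rather than on the HTTP status alone. A sketch under that assumption; `allowlist_next_step` and its output strings are hypothetical.

```bash
# Hypothetical helper: read an error body on stdin and suggest a next step.
allowlist_next_step() {
  # Simplified extraction of error.details.error_code.
  code=$(tr -d '[:space:]' | sed -n 's/.*"error_code":"\([a-z_]*\)".*/\1/p')
  case "$code" in
    ip_allowlist_busy) echo 'repeat the request' ;;
    ip_allowlist_version_mismatch) echo 'read the list again and reapply the change' ;;
    ip_allowlist_too_many_changes) echo 'split the change across requests' ;;
    ip_allowlist_changes_disabled) echo 'contact Anthropic support' ;;
    '') echo 'handle as a general HTTP error' ;;  # no error_code in the body
    *) echo "resolve $code before retrying" ;;
  esac
}

# prints "repeat the request"
echo '{"error": {"details": {"error_code": "ip_allowlist_busy"}}}' | allowlist_next_step
```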

#### Example

```bash
curl https://api.anthropic.com/v1/organizations/ip_allowlist \
    -H 'Content-Type: application/json' \
    -H 'anthropic-version: 2026-10-21' \
    -H 'anthropic-beta: admin-ip-allowlist-2026-10-22' \
    -H "Authorization: Bearer $ANTHROPIC_API_KEY" \
    -d '{
          "ip_ranges": [
            "192.0.2.0/24",
            "2001:db8::/48"
          ],
          "ip_ranges_version": "308c1d686d21b8f5ba8ad995ce27a5c68ffb2278b0979e6446406b4fdb02a5ae"
        }'
```

##### Response (200)

```json
{
  "enforcement": {
    "admin_access": {
      "type": "any_address"
    },
    "type": "enabled"
  },
  "ip_ranges": [
    "192.0.2.0/24",
    "2001:db8::/48"
  ],
  "ip_ranges_version": "308c1d686d21b8f5ba8ad995ce27a5c68ffb2278b0979e6446406b4fdb02a5ae",
  "type": "ip_allowlist"
}
```

## Organization › Usage Report

### Get Messages Usage Report

**GET** `/v1/organizations/usage_report/messages`

[Legacy] Get a report of your organization's Messages API usage, aggregated into time buckets.

This endpoint is part of the legacy Usage and Cost API. For new integrations, use [`GET /v1/organizations/analytics/usage`](https://platform.claude.com/docs/en/api/beta/organization/analytics/usage/list?sdk=http) in the Usage and Cost Analytics API instead. To move an existing integration, see [Migrate from the Usage and Cost API](https://platform.claude.com/docs/en/manage-claude/usage-cost-analytics-api?sdk=http#migrate-from-usage-cost-api).

#### Query parameters

- `starting_at: string`

  Returns time buckets that start on or after this RFC 3339 timestamp.
  Each time bucket is snapped to the start of the minute, hour, or day in UTC.

  format: date-time

- `"account_ids[]": optional array of string`

  Restrict usage returned to the specified user account ID(s).

- `"api_key_ids[]": optional array of string`

  Restrict usage returned to the specified API key ID(s).

- `bucket_width: optional "1d" or "1h" or "1m"`

  Time granularity of the response data.

  default: 1d

  - `"1d"`

  - `"1h"`

  - `"1m"`

- `"context_window[]": optional array of BetaAnalyticsContextWindow`

  Restrict usage returned to the specified context window(s). See the `context_window` response field for how a request is classified.

  - `"0-200k"`

  - `"200k-1M"`

- `ending_at: optional string`

  Returns time buckets that end before this RFC 3339 timestamp.

  format: date-time

- `"group_by[]": optional array of "account_id" or "api_key_id" or "context_window" or 6 more`

  Group by any subset of the available options.

  - `"account_id"`

  - `"api_key_id"`

  - `"context_window"`

  - `"inference_geo"`

  - `"model"`

  - `"service_account_id"`

  - `"service_tier"`

  - `"speed"`

  - `"workspace_id"`

- `"inference_geos[]": optional array of BetaAnalyticsInferenceGeoFilter`

  Restrict usage returned to the specified inference geo(s). Use `not_available` for models that do not support specifying `inference_geo`.

  - `"global"`

  - `"not_available"`

  - `"us"`

- `limit: optional number`

  Maximum number of time buckets to return in the response.

  The default and max limits depend on `bucket_width`:

  - `"1d"`: Default of 7 days, maximum of 31 days
  - `"1h"`: Default of 24 hours, maximum of 168 hours
  - `"1m"`: Default of 60 minutes, maximum of 1440 minutes

- `"models[]": optional array of string`

  Restrict usage returned to the specified model(s).

- `page: optional string`

  Optionally set to the `next_page` token from the previous response.

- `"service_account_ids[]": optional array of string`

  Restrict usage returned to the specified service account ID(s).

- `"service_tiers[]": optional array of BetaAnalyticsServiceTier`

  Restrict usage returned to the specified service tier(s).

  - `"batch"`

  - `"flex"`

  - `"flex_discount"`

  - `"priority"`

  - `"priority_on_demand"`

  - `"standard"`

- `"speeds[]": optional array of "standard" or "fast"`

  Restrict usage returned to the specified speed(s).

  - `"standard"`

  - `"fast"`

- `"workspace_ids[]": optional array of string`

  Restrict usage returned to the specified workspace ID(s).
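
To show how these parameters combine, the sketch below requests hourly buckets grouped by model and workspace. It assumes that parameters ending in `[]` are sent by repeating the name once per value; `hourly_usage_by_model` is a hypothetical name.

```bash
# Hypothetical helper: $1 and $2 are RFC 3339 start and end timestamps.
hourly_usage_by_model() {
  # limit=168 is the maximum for 1h buckets, which covers seven days.
  # Assumption: array parameters are repeated, one value each.
  curl -sS -G https://api.anthropic.com/v1/organizations/usage_report/messages \
      -H 'anthropic-version: 2026-10-21' \
      -H "Authorization: Bearer $ANTHROPIC_API_KEY" \
      --data-urlencode "starting_at=$1" \
      --data-urlencode "ending_at=$2" \
      -d 'bucket_width=1h' \
      -d 'limit=168' \
      -d 'group_by[]=model' \
      -d 'group_by[]=workspace_id'
}
```

For example, `hourly_usage_by_model 2025-08-01T00:00:00Z 2025-08-08T00:00:00Z` spans one week. The timestamps are URL-encoded so that an offset such as `+02:00` is sent intact.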

#### Headers

- `"anthropic-version": optional string`

  The version of the Claude API you want to use.

  Read more about versioning and our version history [here](https://platform.claude.com/docs/en/api/versioning?sdk=http).

- `"anthropic-beta": optional array of AnthropicBeta`

  Optional header to specify the beta version(s) you want to use.

  - `string`

  - `"computer-use-2024-10-22"`

  - `"computer-use-2025-01-24"`

  - `"output-128k-2025-02-19"`

  - `"mcp-client-2025-04-04"`

  - `"mcp-client-2025-11-20"`

  - `"dev-full-thinking-2025-05-14"`

  - `"interleaved-thinking-2025-05-14"`

  - `"code-execution-2025-05-22"`

  - `"context-1m-2025-08-07"`

  - `"context-management-2025-06-27"`

  - `"model-context-window-exceeded-2025-08-26"`

  - `"fast-mode-2026-02-01"`

  - `"output-300k-2026-03-24"`

  - `"user-profiles-2026-03-24"`

  - `"user-profiles-2026-08-18"`

  - `"user-profiles-2026-09-04"`

  - `"advisor-tool-2026-03-01"`

  - `"managed-agents-2026-04-01"`

  - `"dreaming-2026-04-21"`

  - `"thinking-token-count-2026-05-13"`

  - `"server-side-fallback-2026-06-01"`

  - `"server-side-fallback-2026-07-01"`

  - `"fallback-credit-2026-06-01"`

  - `"fallback-credit-2026-07-01"`

  - `"agent-memory-2026-07-22"`

  - `"mid-conversation-tool-changes-2026-07-01"`

  - `"compact-2026-01-12"`

  - `"computer-use-2025-11-24"`

  - `"mcp-tunnels-2026-06-22"`

  - `"structured-outputs-2025-11-13"`

  - `"task-budgets-2026-03-13"`

  - `"thinking-display-updates-2026-08-18"`

  - `"mid-conversation-output-config-2026-07-01"`

  - `"thinking-binding-controls-2026-08-01"`

  - `"mid-conversation-system-clear-at-2026-08-21"`

  - `"compact-2026-09-04"`

  - `"inline-tools-2026-09-15"`

  - `"mcp-client-2026-09-15"`

  - `"ce-plugins-2026-09-01"`

  - `"spend-limit-reads-2026-09-26"`

  - `"telemetry-destinations-2026-08-11"`

  - `"webhooks-2026-10-07"`

  - `"admin-user-sign-out-2026-10-08"`

  - `"message-threads-2026-08-12"`

  - `"analytics-usage-cost-2026-08-24"`

  - `"experimental-claude-tag-2026-10-21"`

  - `"admin-ip-allowlist-2026-10-22"`

  - `"ce-claude-code-managed-settings-2026-10-06"`

  - `"ce-connectors-2026-09-16"`

  - `"ce-project-tags-2026-10-09"`

  - `"efs-2026-10-01"`

  - `"google-managed-data-controls-2026-09-01"`

  - `"mcp-client-2026-11-21"`

  - `"platform-efs-attestation-2026-11-05"`

  - `"resumption-2026-10-08"`

  - `"thinking-display-titles-2026-12-01"`

  - `"user-profiles-billing-2026-10-01"`

#### Returns

- `BetaMessagesUsageReport object`

  - `data: array of object`

    List of time buckets for this page, oldest first: one per `bucket_width` interval, including intervals with no usage (their `results` list is empty). A page holds at most `limit` buckets.

    - `ending_at: string`

      End of the time bucket (exclusive) in RFC 3339 format.

      format: date-time

    - `results: array of object`

      List of usage items for this time bucket. There may be multiple items if one or more `group_by[]` parameters are specified.

      - `account_id: string or null`

        ID of the user account that made the request. `null` if not grouping by account or if no user account made the request.

      - `api_key_id: string or null`

        ID of the API key used. `null` if not grouping by API key or if the request did not use an API key, as with usage in the Claude Console or from most Claude Managed Agents sessions.

      - `cache_creation: BetaCacheCreation`

        The number of input tokens for cache creation.

        - `ephemeral_1h_input_tokens: number`

          The number of input tokens used to create the 1-hour cache entry.

          default: 0, minimum: 0

        - `ephemeral_5m_input_tokens: number`

          The number of input tokens used to create the 5-minute cache entry.

          default: 0, minimum: 0

      - `cache_read_input_tokens: number`

        The number of input tokens read from the cache.

      - `context_window: BetaAnalyticsContextWindow or null`

        Context window used. `null` if not grouping by context window.

        A request is classified by comparing its prompt size with its model's own long-context boundary, the same boundary that billing uses. The two values are labels for the two classes, not literal ranges: where a model's boundary is below 200k, a request whose prompt exceeds that boundary is reported under `200k-1M`, and a `0-200k` filter does not return it. Where the report cannot determine a model's boundary, it uses 200k instead. Usage stored before this classification took effect may still be reported under its earlier value, at any `bucket_width`, until it expires. Billed amounts are not affected.

        - `"0-200k"`

        - `"200k-1M"`

      - `inference_geo: BetaAnalyticsInferenceGeoFilter or null`

        Inference geo used. This is the request's `inference_geo` parameter if set, otherwise the workspace's `default_inference_geo`.
        For models that do not support specifying `inference_geo`, the value is `"not_available"`. Always `null` if not grouping by inference geo.

        - `"global"`

        - `"not_available"`

        - `"us"`

      - `model: string or null`

        Model used. `null` if not grouping by model.

      - `output_tokens: number`

        The number of output tokens generated.

      - `server_tool_use: BetaAnalyticsServerToolUse`

        Server-side tool usage metrics.

        - `web_search_requests: number`

          The number of web search requests made.

      - `service_account_id: string or null`

        ID of the service account that made the request. `null` if not grouping by service account or if no service account made the request. This can be the ID of an Anthropic-managed service account, such as one that runs Claude Managed Agents sessions, which the Service Accounts endpoints do not return.

      - `service_tier: BetaAnalyticsServiceTier or null`

        Service tier used. `null` if not grouping by service tier.

        - `"batch"`

        - `"flex"`

        - `"flex_discount"`

        - `"priority"`

        - `"priority_on_demand"`

        - `"standard"`

      - `speed: "standard" or "fast" or null`

        Speed of the usage. `null` if not grouping by speed.

        - `"standard"`

        - `"fast"`

      - `uncached_input_tokens: number`

        The number of uncached input tokens processed.

      - `workspace_id: string or null`

        ID of the workspace used. `null` if not grouping by workspace or if the usage is in the default workspace.

    - `starting_at: string`

      Start of the time bucket (inclusive) in RFC 3339 format.

      format: date-time

  - `has_more: boolean`

    Indicates if there are more results.

  - `next_page: string or null`

    Opaque cursor for the next page, or `null` when `has_more` is false. Pass it as the `page` parameter in the next request.
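
The `context_window` labels are easy to misread as literal ranges, so here is a sketch of the classification rule as described above. `context_window_label` is hypothetical, reading 200k as 200,000 tokens is an assumption, and the 128,000-token boundary is an invented value, not a real model's.

```bash
# Hypothetical helper: $1 is the prompt size, $2 the model's boundary if known.
context_window_label() {
  boundary=${2:-200000}  # assumption: the 200k fallback is 200,000 tokens
  if [ "$1" -gt "$boundary" ]; then
    echo '200k-1M'
  else
    echo '0-200k'
  fi
}

context_window_label 150000 128000  # prints 200k-1M (invented boundary)
context_window_label 150000         # prints 0-200k (boundary unknown)
```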

#### Example

```bash
curl -G https://api.anthropic.com/v1/organizations/usage_report/messages \
    -H 'anthropic-version: 2026-10-21' \
    -H "Authorization: Bearer $ANTHROPIC_API_KEY" \
    -d 'starting_at=2024-10-30T23:58:27.427722Z'
```

##### Response (200)

```json
{
  "data": [
    {
      "ending_at": "2025-08-02T00:00:00Z",
      "results": [
        {
          "account_id": "user_01WxYzAbCdEfGhJkMnPqRsTu",
          "api_key_id": "apikey_01BcDeFgHjKmNpQrStUvWxYz",
          "cache_creation": {
            "ephemeral_1h_input_tokens": 0,
            "ephemeral_5m_input_tokens": 0
          },
          "cache_read_input_tokens": 200,
          "context_window": "0-200k",
          "inference_geo": "global",
          "model": "claude-opus-5-5",
          "output_tokens": 500,
          "server_tool_use": {
            "web_search_requests": 10
          },
          "service_account_id": "svac_01Hk3R9TWxq7CfQak00OiVw4",
          "service_tier": "standard",
          "speed": "standard",
          "uncached_input_tokens": 1500,
          "workspace_id": "wrkspc_01AbCdEfGhJkLmNpQrStUvWx"
        }
      ],
      "starting_at": "2025-08-01T00:00:00Z"
    }
  ],
  "has_more": true,
  "next_page": "page_MjAyNS0wNS0xNFQwMDowMDowMFo="
}
```
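
Input tokens are split across several fields in each result. The sketch below adds them into one figure, assuming the uncached, cache read, and cache creation counts do not overlap. The `total_input_tokens` name is hypothetical, and the text matching is a stand-in for a JSON parser.

```bash
# Hypothetical helper: sum all input token fields in a response read from stdin.
# Assumption: the four fields are disjoint, so adding them gives the total.
total_input_tokens() {
  grep -oE '"(uncached_input_tokens|cache_read_input_tokens|ephemeral_1h_input_tokens|ephemeral_5m_input_tokens)": *[0-9]+' |
    awk -F: '{ total += $2 } END { printf "%.0f\n", total }'
}

# Values taken from the sample response: 1500 + 200 + 0 + 0.
echo '{"uncached_input_tokens": 1500, "cache_read_input_tokens": 200, "cache_creation": {"ephemeral_1h_input_tokens": 0, "ephemeral_5m_input_tokens": 0}}' |
  total_input_tokens
# prints 1700
```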

#### Example (Google Cloud, Anthropic managed)

```bash
curl -G https://claude.googleapis.com/v1/projects/$ANTHROPIC_GOOGLE_CLOUD_PROJECT/locations/global/claudeOrganization/invoke/v1/organizations/usage_report/messages \
    -H 'anthropic-version: 2026-10-21' \
    -H "Authorization: Bearer $(gcloud auth application-default print-access-token)" \
    -d 'starting_at=2024-10-30T23:58:27.427722Z'
```

### Get Claude Code Usage Report

**GET** `/v1/organizations/usage_report/claude_code`

Retrieve daily aggregated usage metrics for Claude Code users.
Use these metrics to analyze developer productivity and build custom dashboards.

#### Query parameters

- `starting_at: string`

  UTC date in `YYYY-MM-DD` format. Returns metrics for this single day only.

  format: date, pattern: ^\d{4}-\d{2}-\d{2}$

- `limit: optional number`

  Number of records per page (default: 20, max: 1000).

  default: 20, minimum: 1, maximum: 1000

- `page: optional string`

  Opaque cursor token from the previous response's `next_page` field.
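
Because each request covers a single UTC day, a date range takes one request per day. The sketch below shows one way to do that. The `each_day` and `fetch_claude_code_range` names are hypothetical, it assumes GNU `date` (the `-d` flag behaves differently on macOS), and it fetches only the first page for each day.

```bash
# Hypothetical helper: print each UTC date from $1 to $2, inclusive.
# Assumption: GNU date, which parses YYYY-MM-DD and @epoch with -d.
each_day() {
  t=$(date -u -d "$1" +%s) || return 1
  end=$(date -u -d "$2" +%s) || return 1
  while [ "$t" -le "$end" ]; do
    date -u -d "@$t" +%Y-%m-%d
    t=$((t + 86400))  # advance one day in epoch seconds
  done
}

# Hypothetical helper: request the first page (up to 1000 records) for each day.
fetch_claude_code_range() {
  for day in $(each_day "$1" "$2"); do
    curl -sS --fail -G https://api.anthropic.com/v1/organizations/usage_report/claude_code \
        -H 'anthropic-version: 2026-10-21' \
        -H "Authorization: Bearer $ANTHROPIC_API_KEY" \
        -d "starting_at=$day" \
        -d 'limit=1000' || return 1
    echo  # separate the response bodies
  done
}
```

For example, `fetch_claude_code_range 2025-08-01 2025-08-07` sends seven requests. A day with more than 1000 records still needs follow-up requests using `page`.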

#### Headers

- `"anthropic-version": optional string`

  The version of the Claude API you want to use.

  Read more about versioning and our version history [here](https://platform.claude.com/docs/en/api/versioning?sdk=http).

#### Returns

- `BetaClaudeCodeUsageReport object`

  - `data: array of object`

    List of Claude Code usage records for the requested date.

    - `actor: UserActor or APIActor`

      The user or API key that performed the Claude Code actions.

      - `UserActor object`

        - `type: "user_actor"`

          Actor type. Always `"user_actor"` for a user.

        - `email_address: string`

          Email address of the user who performed Claude Code actions.

      - `APIActor object`

        - `type: "api_actor"`

          Actor type. Always `"api_actor"` for an API key.

        - `api_key_name: string`

          Name of the API key used to perform Claude Code actions.

    - `core_metrics: object`

      Core productivity metrics measuring Claude Code usage and impact.

      - `commits_by_claude_code: number`

        Number of Git commits created through Claude Code's commit functionality.

      - `lines_of_code: object`

        Statistics on code changes made through Claude Code.

        - `added: number`

          Total number of lines of code added across all files by Claude Code.

        - `removed: number`

          Total number of lines of code removed across all files by Claude Code.

      - `num_sessions: number`

        Number of distinct Claude Code sessions initiated by this actor.

      - `pull_requests_by_claude_code: number`

        Number of pull requests created through Claude Code's PR functionality.

    - `customer_type: "api" or "subscription"`

      Type of customer account (`"api"` for API customers, `"subscription"` for Pro/Team customers).

      - `"api"`

      - `"subscription"`

    - `date: string`

      UTC day the usage metrics cover, as an RFC 3339 timestamp at midnight UTC
      (for example `2025-08-08T00:00:00Z`).

      format: date-time

    - `is_remote: boolean`

      Whether the usage came from remote Claude Code sessions, such as Claude Code
      on the web. Remote and local usage are reported as separate rows.

    - `model_breakdown: array of object`

      Token usage and cost breakdown by AI model used.

      - `estimated_cost: object`

        Estimated cost for using this model.

        - `amount: number`

          Estimated cost amount in minor currency units (e.g., cents for USD).

        - `currency: string`

          Currency code for the estimated cost (e.g., `"USD"`).

      - `model: string`

        Name of the AI model used for Claude Code interactions.

      - `tokens: object`

        Token usage breakdown for this model.

        - `cache_creation: number`

          Number of cache creation tokens consumed by this model.

        - `cache_read: number`

          Number of cache read tokens consumed by this model.

        - `input: number`

          Number of input tokens consumed by this model.

        - `output: number`

          Number of output tokens generated by this model.

    - `organization_id: string`

      ID of the organization that owns the Claude Code usage.

    - `terminal_type: string`

      Type of terminal or environment where Claude Code was used.

    - `tool_actions: map[object]`

      Counts of accepted and rejected tool action proposals, keyed by tool type.

      - `accepted: number`

        Number of tool action proposals that the user accepted.

      - `rejected: number`

        Number of tool action proposals that the user rejected.

    - `subscription_type: optional "enterprise" or "team" or null`

      Subscription tier for subscription customers. `null` for API customers.

      - `"enterprise"`

      - `"team"`

  - `has_more: boolean`

    `true` if more records are available beyond the current page.

  - `next_page: string or null`

    Opaque cursor token for fetching the next page of results, or `null` if no more pages are available.

#### Example

```bash
curl -G https://api.anthropic.com/v1/organizations/usage_report/claude_code \
    -H 'anthropic-version: 2026-10-21' \
    -H "Authorization: Bearer $ANTHROPIC_API_KEY" \
    -d 'starting_at=2026-07-01'
```

##### Response (200)

```json
{
  "data": [
    {
      "actor": {
        "email_address": "user@example.com",
        "type": "user_actor"
      },
      "core_metrics": {
        "commits_by_claude_code": 8,
        "lines_of_code": {
          "added": 342,
          "removed": 128
        },
        "num_sessions": 15,
        "pull_requests_by_claude_code": 2
      },
      "customer_type": "api",
      "date": "2025-08-08T00:00:00Z",
      "is_remote": false,
      "model_breakdown": [
        {
          "estimated_cost": {
            "amount": 186,
            "currency": "USD"
          },
          "model": "claude-opus-5-5",
          "tokens": {
            "cache_creation": 2340,
            "cache_read": 8790,
            "input": 45230,
            "output": 12450
          }
        },
        {
          "estimated_cost": {
            "amount": 42,
            "currency": "USD"
          },
          "model": "claude-sonnet-5-5",
          "tokens": {
            "cache_creation": 890,
            "cache_read": 3420,
            "input": 23100,
            "output": 5680
          }
        }
      ],
      "organization_id": "12345678-1234-5678-1234-567812345678",
      "terminal_type": "iTerm.app",
      "tool_actions": {
        "edit_tool": {
          "accepted": 25,
          "rejected": 3
        },
        "multi_edit_tool": {
          "accepted": 12,
          "rejected": 1
        },
        "notebook_edit_tool": {
          "accepted": 5,
          "rejected": 2
        },
        "write_tool": {
          "accepted": 8,
          "rejected": 0
        }
      },
      "subscription_type": "enterprise"
    }
  ],
  "has_more": true,
  "next_page": "page_MjAyNS0wNS0xNFQwMDowMDowMFo="
}
```
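
The response carries raw counts and costs in minor currency units, so an overall acceptance rate and a dollar total have to be derived. The sketch below does both for a saved response. The `sum_field` and `summarize_report` names are hypothetical, and it assumes whole-number values in USD, as in the sample.

```bash
# Hypothetical helper: sum every whole-number field named $1 in file $2.
sum_field() {
  grep -oE "\"$1\": *[0-9]+" "$2" |
    awk -F: '{ total += $2 } END { printf "%.0f\n", total }'
}

# Hypothetical helper: print the acceptance rate and estimated cost for file $1.
summarize_report() {
  accepted=$(sum_field accepted "$1")
  rejected=$(sum_field rejected "$1")
  cents=$(sum_field amount "$1")  # assumption: every amount is in USD cents
  LC_ALL=C awk -v a="$accepted" -v r="$rejected" -v c="$cents" 'BEGIN {
    # Skip the rate when there were no proposals, to avoid dividing by zero.
    if (a + r > 0) printf "acceptance rate: %.1f%%\n", 100 * a / (a + r)
    printf "estimated cost: $%.2f\n", c / 100
  }'
}
```

For the sample response, 50 accepted and 6 rejected proposals give an acceptance rate of 89.3%, and 186 + 42 cents give an estimated cost of $2.28.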

## Organization › Cost Report

### Get Cost Report

**GET** `/v1/organizations/cost_report`

[Legacy] Get a report of your organization's Claude API costs in USD, aggregated into daily buckets.

This endpoint is part of the legacy Usage and Cost API. For new integrations, use [`GET /v1/organizations/analytics/cost`](https://platform.claude.com/docs/en/api/beta/organization/analytics/cost/list?sdk=http) in the Usage and Cost Analytics API instead. To move an existing integration, see [Migrate from the Usage and Cost API](https://platform.claude.com/docs/en/manage-claude/usage-cost-analytics-api?sdk=http#migrate-from-usage-cost-api).

#### Query parameters

- `starting_at: string`

  Time buckets that start on or after this RFC 3339 timestamp will be returned.
  Each time bucket will be snapped to the start of the minute/hour/day in UTC.

  format: date-time

- `bucket_width: optional "1d"`

  Time granularity of the response data.

  default: 1d

- `ending_at: optional string`

  Returns time buckets that end before this RFC 3339 timestamp.

  format: date-time

- `"group_by[]": optional array of "description" or "workspace_id"`

  Group by any subset of the available options.

  - `"description"`

  - `"workspace_id"`

- `limit: optional number`

  Maximum number of time buckets to return in the response.

  default: 7, minimum: 1, maximum: 31

- `page: optional string`

  The `next_page` token from the previous response. Omit to fetch the first page.
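
These parameters can be combined to request a bounded, grouped report. The sketch below groups by both options and asks for the maximum of 31 daily buckets. The `cost_breakdown` name is hypothetical, and it assumes array values are sent by repeating the `group_by[]` parameter.

```bash
# Hypothetical helper: request costs between timestamps $1 and $2.
# Assumption: repeating group_by[] selects multiple groupings.
# %5B%5D is the URL-encoded form of [].
cost_breakdown() {
  curl -sS --fail -G https://api.anthropic.com/v1/organizations/cost_report \
      -H 'anthropic-version: 2026-10-21' \
      -H "Authorization: Bearer $ANTHROPIC_API_KEY" \
      --data-urlencode "starting_at=$1" \
      --data-urlencode "ending_at=$2" \
      -d 'group_by%5B%5D=workspace_id' \
      -d 'group_by%5B%5D=description' \
      -d 'limit=31'
}
```

For example: `cost_breakdown 2025-08-01T00:00:00Z 2025-09-01T00:00:00Z`.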

#### Headers

- `"anthropic-version": optional string`

  The version of the Claude API you want to use.

  Read more about versioning and our version history [here](https://platform.claude.com/docs/en/api/versioning?sdk=http).

- `"anthropic-beta": optional array of AnthropicBeta`

  Optional header specifying the beta versions you want to use.

  - `string`

  - `"computer-use-2024-10-22"`

  - `"computer-use-2025-01-24"`

  - `"output-128k-2025-02-19"`

  - `"mcp-client-2025-04-04"`

  - `"mcp-client-2025-11-20"`

  - `"dev-full-thinking-2025-05-14"`

  - `"interleaved-thinking-2025-05-14"`

  - `"code-execution-2025-05-22"`

  - `"context-1m-2025-08-07"`

  - `"context-management-2025-06-27"`

  - `"model-context-window-exceeded-2025-08-26"`

  - `"fast-mode-2026-02-01"`

  - `"output-300k-2026-03-24"`

  - `"user-profiles-2026-03-24"`

  - `"user-profiles-2026-08-18"`

  - `"user-profiles-2026-09-04"`

  - `"advisor-tool-2026-03-01"`

  - `"managed-agents-2026-04-01"`

  - `"dreaming-2026-04-21"`

  - `"thinking-token-count-2026-05-13"`

  - `"server-side-fallback-2026-06-01"`

  - `"server-side-fallback-2026-07-01"`

  - `"fallback-credit-2026-06-01"`

  - `"fallback-credit-2026-07-01"`

  - `"agent-memory-2026-07-22"`

  - `"mid-conversation-tool-changes-2026-07-01"`

  - `"compact-2026-01-12"`

  - `"computer-use-2025-11-24"`

  - `"mcp-tunnels-2026-06-22"`

  - `"structured-outputs-2025-11-13"`

  - `"task-budgets-2026-03-13"`

  - `"thinking-display-updates-2026-08-18"`

  - `"mid-conversation-output-config-2026-07-01"`

  - `"thinking-binding-controls-2026-08-01"`

  - `"mid-conversation-system-clear-at-2026-08-21"`

  - `"compact-2026-09-04"`

  - `"inline-tools-2026-09-15"`

  - `"mcp-client-2026-09-15"`

  - `"ce-plugins-2026-09-01"`

  - `"spend-limit-reads-2026-09-26"`

  - `"telemetry-destinations-2026-08-11"`

  - `"webhooks-2026-10-07"`

  - `"admin-user-sign-out-2026-10-08"`

  - `"message-threads-2026-08-12"`

  - `"analytics-usage-cost-2026-08-24"`

  - `"experimental-claude-tag-2026-10-21"`

  - `"admin-ip-allowlist-2026-10-22"`

  - `"ce-claude-code-managed-settings-2026-10-06"`

  - `"ce-connectors-2026-09-16"`

  - `"ce-project-tags-2026-10-09"`

  - `"efs-2026-10-01"`

  - `"google-managed-data-controls-2026-09-01"`

  - `"mcp-client-2026-11-21"`

  - `"platform-efs-attestation-2026-11-05"`

  - `"resumption-2026-10-08"`

  - `"thinking-display-titles-2026-12-01"`

  - `"user-profiles-billing-2026-10-01"`

#### Returns

- `BetaCostReport object`

  - `data: array of object`

    List of time buckets for this page, oldest first: one per `bucket_width` interval, including intervals with no costs (their `results` list is empty). A page holds at most `limit` buckets.

    - `ending_at: string`

      End of the time bucket (exclusive) in RFC 3339 format.

      format: date-time

    - `results: array of object`

      List of cost items for this time bucket. There may be multiple items if one or more `group_by[]` parameters are specified.

      - `amount: string`

        Cost amount in the lowest currency unit (e.g., cents) as a decimal string. For example, `"123.45"` in `"USD"` represents `$1.2345`, or about `$1.23`.

      - `context_window: BetaAnalyticsContextWindow or null`

        Input context window used. `null` if not grouping by description or for non-token costs.

        - `"0-200k"`

        - `"200k-1M"`

      - `cost_type: "code_execution" or "session_usage" or "tokens" or "web_search" or null`

        Type of cost. `null` if not grouping by description.

        - `"code_execution"`

        - `"session_usage"`

        - `"tokens"`

        - `"web_search"`

      - `currency: string`

        Currency code for the cost amount. Currently always `"USD"`.

      - `description: string or null`

        Description of the cost item. `null` if not grouping by description.

      - `inference_geo: BetaAnalyticsInferenceGeoFilter or null`

        Inference geo used. Matches the request's `inference_geo` parameter if set, otherwise the workspace's `default_inference_geo`.
        For models that do not support specifying `inference_geo`, the value is `"not_available"`. Always `null` if not grouping by inference geo.

        - `"global"`

        - `"not_available"`

        - `"us"`

      - `model: string or null`

        Model name used. `null` if not grouping by description, for non-token costs, or for token costs with no model ID.

      - `service_tier: "batch" or "standard" or null`

        Service tier used. `null` if not grouping by description or for non-token costs.

        - `"batch"`

        - `"standard"`

      - `speed: "standard" or "fast" or null`

        Speed used. `null` if not grouping by description or for non-token costs.

        - `"standard"`

        - `"fast"`

      - `token_type: BetaAnalyticsTokenType or null`

        Type of token. `null` if not grouping by description or for non-token costs.

        - `"cache_creation.ephemeral_1h_input_tokens"`

        - `"cache_creation.ephemeral_5m_input_tokens"`

        - `"cache_read_input_tokens"`

        - `"output_tokens"`

        - `"uncached_input_tokens"`

      - `workspace_id: string or null`

        ID of the Workspace this cost is associated with. `null` if not grouping by workspace or if the cost is in the default workspace.

    - `starting_at: string`

      Start of the time bucket (inclusive) in RFC 3339 format.

      format: date-time

  - `has_more: boolean`

    Whether more results are available beyond the current page.

  - `next_page: string or null`

    Opaque cursor for the next page, or `null` when `has_more` is false. Pass it as the `page` parameter in the next request.

#### Errors

Any method can also return the general [HTTP errors](https://platform.claude.com/docs/en/api/errors?sdk=http).

Each code below is the value of `error.details.error_code` in the response body.

- `report_page_too_large` (HTTP status 400)

  The requested page of the report has more usage than one page can hold. Send a lower `limit` and page through the rest.

- `too_many_report_groups` (HTTP status 400)

  A day in the report has usage in more groups than the report can return. The error message names the endpoint to use instead.
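
One way to handle `report_page_too_large` is to retry with a smaller `limit` until the page fits. The sketch below halves the limit on each failure. The `fetch_cost_page` name and the halving strategy are assumptions for illustration, and it detects the error by matching the code as text in the response body.

```bash
# Hypothetical helper: fetch one page, shrinking limit until the page fits.
fetch_cost_page() {
  starting_at=$1
  limit=31
  while :; do
    # --fail is omitted so the error body is available for inspection.
    body=$(curl -sS -G https://api.anthropic.com/v1/organizations/cost_report \
        -H 'anthropic-version: 2026-10-21' \
        -H "Authorization: Bearer $ANTHROPIC_API_KEY" \
        --data-urlencode "starting_at=$starting_at" \
        -d "limit=$limit") || return 1
    case $body in
      *'"report_page_too_large"'*)
        # Give up once the minimum limit of 1 has also failed.
        [ "$limit" -gt 1 ] || { printf '%s\n' "$body" >&2; return 1; }
        limit=$((limit / 2))  # assumed strategy: 31, 15, 7, 3, 1
        ;;
      *)
        # Any other body, including other errors, is passed to the caller.
        printf '%s\n' "$body"
        return 0
        ;;
    esac
  done
}
```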

#### Example

```bash
curl -G https://api.anthropic.com/v1/organizations/cost_report \
    -H 'anthropic-version: 2026-10-21' \
    -H "Authorization: Bearer $ANTHROPIC_API_KEY" \
    -d 'starting_at=2024-10-30T23:58:27.427722Z'
```

##### Response (200)

```json
{
  "data": [
    {
      "ending_at": "2025-08-02T00:00:00Z",
      "results": [
        {
          "amount": "123.78912",
          "context_window": "0-200k",
          "cost_type": "tokens",
          "currency": "USD",
          "description": "Claude Opus 5.5 Usage - Input Tokens",
          "inference_geo": "global",
          "model": "claude-opus-5-5",
          "service_tier": "standard",
          "speed": "standard",
          "token_type": "cache_creation.ephemeral_1h_input_tokens",
          "workspace_id": "wrkspc_01AbCdEfGhJkLmNpQrStUvWx"
        }
      ],
      "starting_at": "2025-08-01T00:00:00Z"
    }
  ],
  "has_more": true,
  "next_page": "page_MjAyNS0wNS0xNFQwMDowMDowMFo="
}
```
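
Since `amount` is a decimal string in cents, converting to dollars means dividing by 100. The sketch below sums all amounts first and rounds once at the end, so fractional cents are not lost item by item. The `total_cost_usd` name is hypothetical, and `awk` uses floating point, so a decimal library is a safer choice for billing reconciliation.

```bash
# Hypothetical helper: total the amount fields read from stdin, in dollars.
total_cost_usd() {
  grep -oE '"amount": *"[^"]*"' |
    cut -d'"' -f4 |
    LC_ALL=C awk '{ cents += $1 } END { printf "%.2f\n", cents / 100 }'
}

# Amount taken from the sample response: 123.78912 cents is 1.2378912 dollars.
echo '{"amount": "123.78912", "currency": "USD"}' | total_cost_usd
# prints 1.24
```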

## Organization › MCP Tunnels

### List Tunnels

**GET** `/v1/organizations/tunnels`

**Deprecated.** This Admin API endpoint is superseded by `/v1/tunnels` on the Claude API and will be removed after a migration window. New integrations should use [`/v1/tunnels`](https://platform.claude.com/docs/en/api/beta/tunnels?sdk=http) with the `anthropic-beta: mcp-tunnels-2026-06-22` header and a WIF token carrying the `workspace:manage_tunnels` scope. Existing integrations continue to work with the `mcp-tunnels-2026-05-19` header and `org:manage_tunnels` scope during the migration window.

List the organization's tunnels.

Results span the caller's organization, ordered by creation time
(newest first). Use `workspace_id` to filter to a single workspace;
archived tunnels are excluded unless `include_archived` is set.

#### Query parameters

- `include_archived: optional boolean`

  Include archived tunnels in the results. Archived tunnels are excluded by
  default.

  default: false

- `limit: optional number`

  Maximum number of tunnels to return in a single page.

  default: 20, minimum: 1, maximum: 1000

- `page: optional string`

  Opaque pagination cursor from a previous response's `next_page`. Omit to
  fetch the first page.

- `workspace_id: optional string`

  Return only tunnels in this Workspace. Accepts a `wrkspc_`-prefixed
  Workspace ID; omit to list tunnels across all Workspaces.

#### Headers

- `"anthropic-version": optional string`

  The version of the Claude API you want to use.

  Read more about versioning and our version history [here](https://platform.claude.com/docs/en/api/versioning?sdk=http).

- `"anthropic-beta": array of AnthropicBeta`

  This endpoint is in beta: requests must send `mcp-tunnels-2026-05-19` in this header.

  - `string`

  - `"computer-use-2024-10-22"`

  - `"computer-use-2025-01-24"`

  - `"output-128k-2025-02-19"`

  - `"mcp-client-2025-04-04"`

  - `"mcp-client-2025-11-20"`

  - `"dev-full-thinking-2025-05-14"`

  - `"interleaved-thinking-2025-05-14"`

  - `"code-execution-2025-05-22"`

  - `"context-1m-2025-08-07"`

  - `"context-management-2025-06-27"`

  - `"model-context-window-exceeded-2025-08-26"`

  - `"fast-mode-2026-02-01"`

  - `"output-300k-2026-03-24"`

  - `"user-profiles-2026-03-24"`

  - `"user-profiles-2026-08-18"`

  - `"user-profiles-2026-09-04"`

  - `"advisor-tool-2026-03-01"`

  - `"managed-agents-2026-04-01"`

  - `"dreaming-2026-04-21"`

  - `"thinking-token-count-2026-05-13"`

  - `"server-side-fallback-2026-06-01"`

  - `"server-side-fallback-2026-07-01"`

  - `"fallback-credit-2026-06-01"`

  - `"fallback-credit-2026-07-01"`

  - `"agent-memory-2026-07-22"`

  - `"mid-conversation-tool-changes-2026-07-01"`

  - `"compact-2026-01-12"`

  - `"computer-use-2025-11-24"`

  - `"mcp-tunnels-2026-06-22"`

  - `"structured-outputs-2025-11-13"`

  - `"task-budgets-2026-03-13"`

  - `"thinking-display-updates-2026-08-18"`

  - `"mid-conversation-output-config-2026-07-01"`

  - `"thinking-binding-controls-2026-08-01"`

  - `"mid-conversation-system-clear-at-2026-08-21"`

  - `"compact-2026-09-04"`

  - `"inline-tools-2026-09-15"`

  - `"mcp-client-2026-09-15"`

  - `"ce-plugins-2026-09-01"`

  - `"spend-limit-reads-2026-09-26"`

  - `"telemetry-destinations-2026-08-11"`

  - `"webhooks-2026-10-07"`

  - `"admin-user-sign-out-2026-10-08"`

  - `"message-threads-2026-08-12"`

  - `"analytics-usage-cost-2026-08-24"`

  - `"experimental-claude-tag-2026-10-21"`

  - `"admin-ip-allowlist-2026-10-22"`

  - `"ce-claude-code-managed-settings-2026-10-06"`

  - `"ce-connectors-2026-09-16"`

  - `"ce-project-tags-2026-10-09"`

  - `"efs-2026-10-01"`

  - `"google-managed-data-controls-2026-09-01"`

  - `"mcp-client-2026-11-21"`

  - `"platform-efs-attestation-2026-11-05"`

  - `"resumption-2026-10-08"`

  - `"thinking-display-titles-2026-12-01"`

  - `"user-profiles-billing-2026-10-01"`

#### Returns

- `data: array of BetaOrganizationTunnel`

  - `type: "tunnel"`

    Object type. Always `tunnel` for Tunnels.

    default: tunnel

  - `id: string`

    ID of the Tunnel.

  - `archived_at: string or null`

    RFC 3339 datetime string indicating when the Tunnel was archived, or
    `null` if it is not archived.

    format: date-time

  - `created_at: string`

    RFC 3339 datetime string indicating when the Tunnel was created.

    format: date-time

  - `display_name: string or null`

    Human-readable name for the Tunnel (1–255 characters), or `null` if unset or
    withheld.

  - `domain: string`

    Anthropic-assigned hostname for the Tunnel. MCP server URLs whose host is a
    subdomain of this value are routed through the Tunnel. Globally unique and
    never reused, even after the Tunnel is archived.

  - `workspace_id: string or null`

    ID of the Workspace this Tunnel belongs to. May be `null` for a Tunnel in
    the default Workspace. A Tunnel never moves to another Workspace.

- `next_page: string or null`

  Opaque cursor for the next page, or `null` if there are no more results.

#### Errors

Any method can also return the general [HTTP errors](https://platform.claude.com/docs/en/api/errors?sdk=http).

Each code below is the value of `error.details.error_code` in the response body.

- `sandbox_egress_restricted` (HTTP status 403)

  The request came from a Claude sandbox with restricted network access, which is not allowed to make this request. Send it from outside the sandbox, or from a sandbox with unrestricted network access.

#### Example

```bash
curl https://api.anthropic.com/v1/organizations/tunnels \
    -H 'anthropic-version: 2026-10-21' \
    -H 'anthropic-beta: mcp-tunnels-2026-05-19' \
    -H "Authorization: Bearer $ANTHROPIC_API_KEY"
```

##### Response (200)

```json
{
  "data": [
    {
      "id": "tnl_01Hx9Kp2RtQvMn3sWbYdLcF8",
      "archived_at": "2024-11-01T23:59:27.427722Z",
      "created_at": "2024-10-30T23:58:27.427722Z",
      "display_name": "Production",
      "domain": "a1b2c3d4.tunnel.anthropic.com",
      "type": "tunnel",
      "workspace_id": "wrkspc_01AbCdEfGhJkLmNpQrStUvWx"
    }
  ],
  "next_page": "page_MjAyNS0wNS0xNFQwMDowMDowMFo="
}
```
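
This response has no `has_more` field, so a `null` `next_page` is the signal to stop paging. The sketch below lists the ID of every tunnel in one Workspace, archived ones included. The `list_tunnel_ids` name is hypothetical, it assumes the filters are resent on every page, and it extracts fields by text matching rather than with a JSON parser.

```bash
# Hypothetical helper: print the ID of each tunnel in Workspace $1.
list_tunnel_ids() {
  workspace_id=$1
  page=""
  while :; do
    # Assumption: the filters are resent with each page request.
    body=$(curl -sS --fail -G https://api.anthropic.com/v1/organizations/tunnels \
        -H 'anthropic-version: 2026-10-21' \
        -H 'anthropic-beta: mcp-tunnels-2026-05-19' \
        -H "Authorization: Bearer $ANTHROPIC_API_KEY" \
        -d 'include_archived=true' \
        --data-urlencode "workspace_id=$workspace_id" \
        ${page:+--data-urlencode "page=$page"}) || return 1
    # The leading quote keeps "workspace_id" from matching.
    printf '%s\n' "$body" | grep -oE '"id": *"[^"]*"' | cut -d'"' -f4
    # A null next_page leaves page empty and ends the loop.
    page=$(printf '%s\n' "$body" | sed -n 's/.*"next_page": *"\([^"]*\)".*/\1/p')
    [ -n "$page" ] || break
  done
}
```

For example: `list_tunnel_ids wrkspc_01AbCdEfGhJkLmNpQrStUvWx`.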

### Get Tunnel

**GET** `/v1/organizations/tunnels/{tunnel_id}`

**Deprecated.** This Admin API endpoint is superseded by `/v1/tunnels` on the Claude API and will be removed after a migration window. New integrations should use [`/v1/tunnels`](https://platform.claude.com/docs/en/api/beta/tunnels?sdk=http) with the `anthropic-beta: mcp-tunnels-2026-06-22` header and a WIF token carrying the `workspace:manage_tunnels` scope. Existing integrations continue to work with the `mcp-tunnels-2026-05-19` header and `org:manage_tunnels` scope during the migration window.

Retrieve a single tunnel in the caller's organization by ID.

#### Path parameters

- `tunnel_id: string`

  ID of the Tunnel.

#### Headers

- `"anthropic-version": optional string`

  The version of the Claude API you want to use.

  Read more about versioning and our version history [here](https://platform.claude.com/docs/en/api/versioning?sdk=http).

- `"anthropic-beta": array of AnthropicBeta`

  This endpoint is in beta: requests must send `mcp-tunnels-2026-05-19` in this header.

  - `string`

  - `"computer-use-2024-10-22"`

  - `"computer-use-2025-01-24"`

  - `"output-128k-2025-02-19"`

  - `"mcp-client-2025-04-04"`

  - `"mcp-client-2025-11-20"`

  - `"dev-full-thinking-2025-05-14"`

  - `"interleaved-thinking-2025-05-14"`

  - `"code-execution-2025-05-22"`

  - `"context-1m-2025-08-07"`

  - `"context-management-2025-06-27"`

  - `"model-context-window-exceeded-2025-08-26"`

  - `"fast-mode-2026-02-01"`

  - `"output-300k-2026-03-24"`

  - `"user-profiles-2026-03-24"`

  - `"user-profiles-2026-08-18"`

  - `"user-profiles-2026-09-04"`

  - `"advisor-tool-2026-03-01"`

  - `"managed-agents-2026-04-01"`

  - `"dreaming-2026-04-21"`

  - `"thinking-token-count-2026-05-13"`

  - `"server-side-fallback-2026-06-01"`

  - `"server-side-fallback-2026-07-01"`

  - `"fallback-credit-2026-06-01"`

  - `"fallback-credit-2026-07-01"`

  - `"agent-memory-2026-07-22"`

  - `"mid-conversation-tool-changes-2026-07-01"`

  - `"compact-2026-01-12"`

  - `"computer-use-2025-11-24"`

  - `"mcp-tunnels-2026-06-22"`

  - `"structured-outputs-2025-11-13"`

  - `"task-budgets-2026-03-13"`

  - `"thinking-display-updates-2026-08-18"`

  - `"mid-conversation-output-config-2026-07-01"`

  - `"thinking-binding-controls-2026-08-01"`

  - `"mid-conversation-system-clear-at-2026-08-21"`

  - `"compact-2026-09-04"`

  - `"inline-tools-2026-09-15"`

  - `"mcp-client-2026-09-15"`

  - `"ce-plugins-2026-09-01"`

  - `"spend-limit-reads-2026-09-26"`

  - `"telemetry-destinations-2026-08-11"`

  - `"webhooks-2026-10-07"`

  - `"admin-user-sign-out-2026-10-08"`

  - `"message-threads-2026-08-12"`

  - `"analytics-usage-cost-2026-08-24"`

  - `"experimental-claude-tag-2026-10-21"`

  - `"admin-ip-allowlist-2026-10-22"`

  - `"ce-claude-code-managed-settings-2026-10-06"`

  - `"ce-connectors-2026-09-16"`

  - `"ce-project-tags-2026-10-09"`

  - `"efs-2026-10-01"`

  - `"google-managed-data-controls-2026-09-01"`

  - `"mcp-client-2026-11-21"`

  - `"platform-efs-attestation-2026-11-05"`

  - `"resumption-2026-10-08"`

  - `"thinking-display-titles-2026-12-01"`

  - `"user-profiles-billing-2026-10-01"`

#### Returns

- `BetaOrganizationTunnel object`

  - `type: "tunnel"`

    Object type. Always `tunnel` for Tunnels.

    default: tunnel

  - `id: string`

    ID of the Tunnel.

  - `archived_at: string or null`

    RFC 3339 datetime string indicating when the Tunnel was archived, or
    `null` if it is not archived.

    format: date-time

  - `created_at: string`

    RFC 3339 datetime string indicating when the Tunnel was created.

    format: date-time

  - `display_name: string or null`

    Human-readable name for the Tunnel (1–255 characters), or `null` if unset or
    withheld.

  - `domain: string`

    Anthropic-assigned hostname for the Tunnel. MCP server URLs whose host is a
    subdomain of this value are routed through the Tunnel. Globally unique and
    never reused, even after the Tunnel is archived.

  - `workspace_id: string or null`

    ID of the Workspace this Tunnel belongs to. May be `null` for a Tunnel in
    the default Workspace. A Tunnel never moves to another Workspace.

#### Errors

Any method can also return the general [HTTP errors](https://platform.claude.com/docs/en/api/errors?sdk=http).

Each code below is the value of `error.details.error_code` in the response body.

- `sandbox_egress_restricted` (HTTP status 403)

  The request came from a Claude sandbox with restricted network access, which is not allowed to make this request. Send it from outside the sandbox, or from a sandbox with unrestricted network access.

#### Example

```bash
curl "https://api.anthropic.com/v1/organizations/tunnels/$TUNNEL_ID" \
    -H 'anthropic-version: 2026-10-21' \
    -H 'anthropic-beta: mcp-tunnels-2026-05-19' \
    -H "Authorization: Bearer $ANTHROPIC_API_KEY"
```

##### Response (200)

```json
{
  "id": "tnl_01Hx9Kp2RtQvMn3sWbYdLcF8",
  "archived_at": "2024-11-01T23:59:27.427722Z",
  "created_at": "2024-10-30T23:58:27.427722Z",
  "display_name": "Production",
  "domain": "a1b2c3d4.tunnel.anthropic.com",
  "type": "tunnel",
  "workspace_id": "wrkspc_01AbCdEfGhJkLmNpQrStUvWx"
}
```
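
The `domain` rule can be checked locally: an MCP server URL is routed through the Tunnel when its host is a subdomain of `domain`. The sketch below illustrates that check and is not the server's routing logic. The `routes_through_tunnel` name and the `mcp` subdomain are hypothetical, and treating the bare `domain` as not routed is an assumption based on a literal reading of "subdomain".

```bash
# Hypothetical helper: succeed if the host of URL $1 is a subdomain of domain $2.
routes_through_tunnel() {
  host=${1#*://}        # drop the scheme
  host=${host%%[/?#]*}  # drop the path, query, and fragment
  host=${host##*@}      # drop any user info
  host=${host%%:*}      # drop the port
  # Hostnames are case-insensitive; $2 is assumed to be lowercase.
  host=$(printf '%s' "$host" | tr '[:upper:]' '[:lower:]')
  case $host in
    ?*."$2") return 0 ;;  # requires at least one label before the domain
    *) return 1 ;;        # assumption: the bare domain does not count
  esac
}

routes_through_tunnel https://mcp.a1b2c3d4.tunnel.anthropic.com/ a1b2c3d4.tunnel.anthropic.com && echo routed
# prints routed
```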

### Archive Tunnel

**POST** `/v1/organizations/tunnels/{tunnel_id}/archive`

**Deprecated.** This Admin API endpoint is superseded by `/v1/tunnels` on the Claude API and will be removed after a migration window. New integrations should use [`/v1/tunnels`](https://platform.claude.com/docs/en/api/beta/tunnels?sdk=http) with the `anthropic-beta: mcp-tunnels-2026-06-22` header and a WIF token carrying the `workspace:manage_tunnels` scope. Existing integrations continue to work with the `mcp-tunnels-2026-05-19` header and `org:manage_tunnels` scope during the migration window.

Archive a tunnel. Archival is irreversible.

Every non-archived certificate on the tunnel is archived in the same
operation, the hostname is retired and never re-allocated, and the
tunnel token is invalidated. Retrying against an already-archived
tunnel changes nothing and returns the tunnel.

#### Path parameters

- `tunnel_id: string`

  ID of the Tunnel.

#### Headers

- `"anthropic-version": optional string`

  The version of the Claude API you want to use.

  Read more about versioning and our version history [here](https://platform.claude.com/docs/en/api/versioning?sdk=http).

- `"anthropic-beta": array of AnthropicBeta`

  This endpoint is in beta: requests must send `mcp-tunnels-2026-05-19` in this header.

  - `string`

  - `"computer-use-2024-10-22"`

  - `"computer-use-2025-01-24"`

  - `"output-128k-2025-02-19"`

  - `"mcp-client-2025-04-04"`

  - `"mcp-client-2025-11-20"`

  - `"dev-full-thinking-2025-05-14"`

  - `"interleaved-thinking-2025-05-14"`

  - `"code-execution-2025-05-22"`

  - `"context-1m-2025-08-07"`

  - `"context-management-2025-06-27"`

  - `"model-context-window-exceeded-2025-08-26"`

  - `"fast-mode-2026-02-01"`

  - `"output-300k-2026-03-24"`

  - `"user-profiles-2026-03-24"`

  - `"user-profiles-2026-08-18"`

  - `"user-profiles-2026-09-04"`

  - `"advisor-tool-2026-03-01"`

  - `"managed-agents-2026-04-01"`

  - `"dreaming-2026-04-21"`

  - `"thinking-token-count-2026-05-13"`

  - `"server-side-fallback-2026-06-01"`

  - `"server-side-fallback-2026-07-01"`

  - `"fallback-credit-2026-06-01"`

  - `"fallback-credit-2026-07-01"`

  - `"agent-memory-2026-07-22"`

  - `"mid-conversation-tool-changes-2026-07-01"`

  - `"compact-2026-01-12"`

  - `"computer-use-2025-11-24"`

  - `"mcp-tunnels-2026-06-22"`

  - `"structured-outputs-2025-11-13"`

  - `"task-budgets-2026-03-13"`

  - `"thinking-display-updates-2026-08-18"`

  - `"mid-conversation-output-config-2026-07-01"`

  - `"thinking-binding-controls-2026-08-01"`

  - `"mid-conversation-system-clear-at-2026-08-21"`

  - `"compact-2026-09-04"`

  - `"inline-tools-2026-09-15"`

  - `"mcp-client-2026-09-15"`

  - `"ce-plugins-2026-09-01"`

  - `"spend-limit-reads-2026-09-26"`

  - `"telemetry-destinations-2026-08-11"`

  - `"webhooks-2026-10-07"`

  - `"admin-user-sign-out-2026-10-08"`

  - `"message-threads-2026-08-12"`

  - `"analytics-usage-cost-2026-08-24"`

  - `"experimental-claude-tag-2026-10-21"`

  - `"admin-ip-allowlist-2026-10-22"`

  - `"ce-claude-code-managed-settings-2026-10-06"`

  - `"ce-connectors-2026-09-16"`

  - `"ce-project-tags-2026-10-09"`

  - `"efs-2026-10-01"`

  - `"google-managed-data-controls-2026-09-01"`

  - `"mcp-client-2026-11-21"`

  - `"platform-efs-attestation-2026-11-05"`

  - `"resumption-2026-10-08"`

  - `"thinking-display-titles-2026-12-01"`

  - `"user-profiles-billing-2026-10-01"`

#### Returns

- `BetaOrganizationTunnel object`

  - `type: "tunnel"`

    Object type. Always `tunnel` for Tunnels.

    default: tunnel

  - `id: string`

    ID of the Tunnel.

  - `archived_at: string or null`

    RFC 3339 datetime string indicating when the Tunnel was archived, or
    `null` if it is not archived.

    format: date-time

  - `created_at: string`

    RFC 3339 datetime string indicating when the Tunnel was created.

    format: date-time

  - `display_name: string or null`

    Human-readable name for the Tunnel (1–255 characters), or `null` if unset or
    withheld.

  - `domain: string`

    Anthropic-assigned hostname for the Tunnel. MCP server URLs whose host is a
    subdomain of this value are routed through the Tunnel. Globally unique and
    never reused, even after the Tunnel is archived.

  - `workspace_id: string or null`

    ID of the Workspace this Tunnel belongs to. May be `null` for a Tunnel in
    the default Workspace. A Tunnel never moves to another Workspace.
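
The routing rule for `domain` can be checked on the client side. This is a minimal sketch, assuming that only strict subdomains match (the bare `domain` does not) and that `domain` is lowercase. The `routes_through_tunnel` helper and the `docs` subdomain are hypothetical.

```bash
# Hypothetical helper: succeed when the URL's host is a subdomain of the tunnel domain.
routes_through_tunnel() {
  domain=$2
  host=${1#*://}        # drop the scheme
  host=${host%%[/?#]*}  # drop the path, query, and fragment
  host=${host##*@}      # drop any user info
  host=${host%%:*}      # drop the port
  host=$(printf '%s' "$host" | tr '[:upper:]' '[:lower:]')
  case $host in
    ?*."$domain") return 0 ;;  # assumption: at least one label must precede the domain
    *) return 1 ;;
  esac
}

# "docs" is a hypothetical subdomain.
routes_through_tunnel 'https://docs.a1b2c3d4.tunnel.anthropic.com/mcp' \
  'a1b2c3d4.tunnel.anthropic.com' && echo routed
```

Matching on the leading dot keeps a host such as `xa1b2c3d4.tunnel.anthropic.com` from passing as a subdomain.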

#### Errors

Any method can also return the general [HTTP errors](https://platform.claude.com/docs/en/api/errors?sdk=http).

Each code below is the value of `error.details.error_code` in the response body.

- `sandbox_egress_restricted` (HTTP status 403)

  The request came from a Claude sandbox with restricted network access, and such sandboxes cannot make this request. Send it from outside the sandbox, or from a sandbox with unrestricted network access.

#### Example

```bash
curl https://api.anthropic.com/v1/organizations/tunnels/$TUNNEL_ID/archive \
    -X POST \
    -H 'Content-Length: 0' \
    -H 'anthropic-version: 2026-10-21' \
    -H 'anthropic-beta: mcp-tunnels-2026-05-19' \
    -H "Authorization: Bearer $ANTHROPIC_API_KEY"
```

##### Response (200)

```json
{
  "id": "tnl_01Hx9Kp2RtQvMn3sWbYdLcF8",
  "archived_at": "2024-11-01T23:59:27.427722Z",
  "created_at": "2024-10-30T23:58:27.427722Z",
  "display_name": "Production",
  "domain": "a1b2c3d4.tunnel.anthropic.com",
  "type": "tunnel",
  "workspace_id": "wrkspc_01AbCdEfGhJkLmNpQrStUvWx"
}
```
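
A caller can tell the sandbox restriction apart from other failures by reading `error.details.error_code`. This is a minimal sketch, assuming the error body contains a single `error_code` field. The `archive_tunnel` helper and its exit statuses are hypothetical.

```bash
# Hypothetical helper: archive a tunnel. Returns 0 on success, 2 when the
# sandbox restriction applies, and 1 on any other failure.
archive_tunnel() {
  # -w appends the HTTP status code on its own line after the body.
  response=$(curl -sS -w '\n%{http_code}' \
    "https://api.anthropic.com/v1/organizations/tunnels/$1/archive" \
    -X POST \
    -H 'Content-Length: 0' \
    -H 'anthropic-version: 2026-10-21' \
    -H 'anthropic-beta: mcp-tunnels-2026-05-19' \
    -H "Authorization: Bearer $ANTHROPIC_API_KEY") || return 1
  http_status=$(printf '%s\n' "$response" | tail -n 1)
  body=$(printf '%s\n' "$response" | sed '$d')

  if [ "$http_status" = 200 ]; then
    printf '%s\n' "$body"
    return 0
  fi

  # Assumption: "error_code" appears at most once in the error body.
  code=$(printf '%s\n' "$body" |
    sed -n 's/.*"error_code"[[:space:]]*:[[:space:]]*"\([^"]*\)".*/\1/p')
  if [ "$http_status" = 403 ] && [ "$code" = sandbox_egress_restricted ]; then
    echo 'Send this request from outside the restricted sandbox.' >&2
    return 2
  fi
  echo "Archive failed with HTTP $http_status" >&2
  return 1
}
```

Retrying from the same restricted sandbox will not help, so a distinct exit status lets a script stop instead of looping.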

### Reveal Tunnel Token

**POST** `/v1/organizations/tunnels/{tunnel_id}/reveal_token`

**Deprecated.** This Admin API endpoint is superseded by `/v1/tunnels` on the Claude API and will be removed after a migration window. New integrations should use [`/v1/tunnels`](https://platform.claude.com/docs/en/api/beta/tunnels?sdk=http) with the `anthropic-beta: mcp-tunnels-2026-06-22` header and a WIF token carrying the `workspace:manage_tunnels` scope. Existing integrations continue to work with the `mcp-tunnels-2026-05-19` header and `org:manage_tunnels` scope during the migration window.

Return the tunnel's current connection token.

The value is fetched live on each call; Anthropic does not store it.
Repeated calls return the same value until the token is rotated.
This endpoint uses `POST` so that the token does not appear in
intermediary access logs.

#### Path parameters

- `tunnel_id: string`

  ID of the Tunnel.

#### Headers

- `"anthropic-version": optional string`

  The version of the Claude API you want to use.

  Read more about versioning and our version history [here](https://platform.claude.com/docs/en/api/versioning?sdk=http).

- `"anthropic-beta": array of AnthropicBeta`

  This endpoint is in beta: requests must send `mcp-tunnels-2026-05-19` in this header.

  - `string`

  - `"computer-use-2024-10-22"`

  - `"computer-use-2025-01-24"`

  - `"output-128k-2025-02-19"`

  - `"mcp-client-2025-04-04"`

  - `"mcp-client-2025-11-20"`

  - `"dev-full-thinking-2025-05-14"`

  - `"interleaved-thinking-2025-05-14"`

  - `"code-execution-2025-05-22"`

  - `"context-1m-2025-08-07"`

  - `"context-management-2025-06-27"`

  - `"model-context-window-exceeded-2025-08-26"`

  - `"fast-mode-2026-02-01"`

  - `"output-300k-2026-03-24"`

  - `"user-profiles-2026-03-24"`

  - `"user-profiles-2026-08-18"`

  - `"user-profiles-2026-09-04"`

  - `"advisor-tool-2026-03-01"`

  - `"managed-agents-2026-04-01"`

  - `"dreaming-2026-04-21"`

  - `"thinking-token-count-2026-05-13"`

  - `"server-side-fallback-2026-06-01"`

  - `"server-side-fallback-2026-07-01"`

  - `"fallback-credit-2026-06-01"`

  - `"fallback-credit-2026-07-01"`

  - `"agent-memory-2026-07-22"`

  - `"mid-conversation-tool-changes-2026-07-01"`

  - `"compact-2026-01-12"`

  - `"computer-use-2025-11-24"`

  - `"mcp-tunnels-2026-06-22"`

  - `"structured-outputs-2025-11-13"`

  - `"task-budgets-2026-03-13"`

  - `"thinking-display-updates-2026-08-18"`

  - `"mid-conversation-output-config-2026-07-01"`

  - `"thinking-binding-controls-2026-08-01"`

  - `"mid-conversation-system-clear-at-2026-08-21"`

  - `"compact-2026-09-04"`

  - `"inline-tools-2026-09-15"`

  - `"mcp-client-2026-09-15"`

  - `"ce-plugins-2026-09-01"`

  - `"spend-limit-reads-2026-09-26"`

  - `"telemetry-destinations-2026-08-11"`

  - `"webhooks-2026-10-07"`

  - `"admin-user-sign-out-2026-10-08"`

  - `"message-threads-2026-08-12"`

  - `"analytics-usage-cost-2026-08-24"`

  - `"experimental-claude-tag-2026-10-21"`

  - `"admin-ip-allowlist-2026-10-22"`

  - `"ce-claude-code-managed-settings-2026-10-06"`

  - `"ce-connectors-2026-09-16"`

  - `"ce-project-tags-2026-10-09"`

  - `"efs-2026-10-01"`

  - `"google-managed-data-controls-2026-09-01"`

  - `"mcp-client-2026-11-21"`

  - `"platform-efs-attestation-2026-11-05"`

  - `"resumption-2026-10-08"`

  - `"thinking-display-titles-2026-12-01"`

  - `"user-profiles-billing-2026-10-01"`

#### Returns

- `BetaOrganizationTunnelToken object`

  - `type: "tunnel_token"`

    Object type. Always `tunnel_token` for Tunnel Tokens.

    default: tunnel_token

  - `id: string`

    Stable identifier for the current token value. Changes when the token is
    rotated.

  - `tunnel_token: string`

    The tunnel's connection token.

#### Errors

Any method can also return the general [HTTP errors](https://platform.claude.com/docs/en/api/errors?sdk=http).

Each code below is the value of `error.details.error_code` in the response body.

- `sandbox_egress_restricted` (HTTP status 403)

  The request came from a Claude sandbox with restricted network access, and such sandboxes cannot make this request. Send it from outside the sandbox, or from a sandbox with unrestricted network access.

#### Example

```bash
curl https://api.anthropic.com/v1/organizations/tunnels/$TUNNEL_ID/reveal_token \
    -X POST \
    -H 'Content-Length: 0' \
    -H 'anthropic-version: 2026-10-21' \
    -H 'anthropic-beta: mcp-tunnels-2026-05-19' \
    -H "Authorization: Bearer $ANTHROPIC_API_KEY"
```

##### Response (200)

```json
{
  "id": "ttkn_bb97000eaec162831399ca9b6684a4fdf5be49ace5683057b017aab5c87e19e0",
  "tunnel_token": "eyJhIjoiRVhBTVBMRSIsInQiOiJFWEFNUExFIiwicyI6IkVYQU1QTEUifQ==",
  "type": "tunnel_token"
}
```
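
Because the response carries a secret, a script may prefer to write the token to a private file and log only its `id`. This is a minimal sketch, assuming neither value contains a double quote. The `save_tunnel_token` helper and the output path are hypothetical.

```bash
# Hypothetical helper: write the token to a file readable only by its owner
# and print the token's stable id.
save_tunnel_token() {
  out_file=$2
  response=$(curl -fsS \
    "https://api.anthropic.com/v1/organizations/tunnels/$1/reveal_token" \
    -X POST \
    -H 'Content-Length: 0' \
    -H 'anthropic-version: 2026-10-21' \
    -H 'anthropic-beta: mcp-tunnels-2026-05-19' \
    -H "Authorization: Bearer $ANTHROPIC_API_KEY") || return 1

  # Assumption: the values contain no double quotes.
  token=$(printf '%s\n' "$response" |
    sed -n 's/.*"tunnel_token"[[:space:]]*:[[:space:]]*"\([^"]*\)".*/\1/p')
  token_id=$(printf '%s\n' "$response" |
    sed -n 's/.*"id"[[:space:]]*:[[:space:]]*"\([^"]*\)".*/\1/p')
  [ -n "$token" ] || return 1

  # umask only affects new files, so remove any existing file first.
  rm -f "$out_file"
  (umask 077 && printf '%s' "$token" > "$out_file") || return 1
  printf '%s\n' "$token_id"
}
```

For example, `save_tunnel_token "$TUNNEL_ID" ./tunnel.token` prints the `id`. Comparing it with a previously recorded `id` shows whether the token has been rotated since.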

### Rotate Tunnel Token

**POST** `/v1/organizations/tunnels/{tunnel_id}/rotate_token`

**Deprecated.** This Admin API endpoint is superseded by `/v1/tunnels` on the Claude API and will be removed after a migration window. New integrations should use [`/v1/tunnels`](https://platform.claude.com/docs/en/api/beta/tunnels?sdk=http) with the `anthropic-beta: mcp-tunnels-2026-06-22` header and a WIF token carrying the `workspace:manage_tunnels` scope. Existing integrations continue to work with the `mcp-tunnels-2026-05-19` header and `org:manage_tunnels` scope during the migration window.

Invalidate the tunnel's current token for new connections and return a fresh value.

Rotation does not sever established connections, but a connector
restarted after rotation must use the new value. You can include an
optional `reason` to record operational context.

#### Path parameters

- `tunnel_id: string`

  ID of the Tunnel.

#### Headers

- `"anthropic-version": optional string`

  The version of the Claude API you want to use.

  Read more about versioning and our version history [here](https://platform.claude.com/docs/en/api/versioning?sdk=http).

- `"anthropic-beta": array of AnthropicBeta`

  This endpoint is in beta: requests must send `mcp-tunnels-2026-05-19` in this header.

  - `string`

  - `"computer-use-2024-10-22"`

  - `"computer-use-2025-01-24"`

  - `"output-128k-2025-02-19"`

  - `"mcp-client-2025-04-04"`

  - `"mcp-client-2025-11-20"`

  - `"dev-full-thinking-2025-05-14"`

  - `"interleaved-thinking-2025-05-14"`

  - `"code-execution-2025-05-22"`

  - `"context-1m-2025-08-07"`

  - `"context-management-2025-06-27"`

  - `"model-context-window-exceeded-2025-08-26"`

  - `"fast-mode-2026-02-01"`

  - `"output-300k-2026-03-24"`

  - `"user-profiles-2026-03-24"`

  - `"user-profiles-2026-08-18"`

  - `"user-profiles-2026-09-04"`

  - `"advisor-tool-2026-03-01"`

  - `"managed-agents-2026-04-01"`

  - `"dreaming-2026-04-21"`

  - `"thinking-token-count-2026-05-13"`

  - `"server-side-fallback-2026-06-01"`

  - `"server-side-fallback-2026-07-01"`

  - `"fallback-credit-2026-06-01"`

  - `"fallback-credit-2026-07-01"`

  - `"agent-memory-2026-07-22"`

  - `"mid-conversation-tool-changes-2026-07-01"`

  - `"compact-2026-01-12"`

  - `"computer-use-2025-11-24"`

  - `"mcp-tunnels-2026-06-22"`

  - `"structured-outputs-2025-11-13"`

  - `"task-budgets-2026-03-13"`

  - `"thinking-display-updates-2026-08-18"`

  - `"mid-conversation-output-config-2026-07-01"`

  - `"thinking-binding-controls-2026-08-01"`

  - `"mid-conversation-system-clear-at-2026-08-21"`

  - `"compact-2026-09-04"`

  - `"inline-tools-2026-09-15"`

  - `"mcp-client-2026-09-15"`

  - `"ce-plugins-2026-09-01"`

  - `"spend-limit-reads-2026-09-26"`

  - `"telemetry-destinations-2026-08-11"`

  - `"webhooks-2026-10-07"`

  - `"admin-user-sign-out-2026-10-08"`

  - `"message-threads-2026-08-12"`

  - `"analytics-usage-cost-2026-08-24"`

  - `"experimental-claude-tag-2026-10-21"`

  - `"admin-ip-allowlist-2026-10-22"`

  - `"ce-claude-code-managed-settings-2026-10-06"`

  - `"ce-connectors-2026-09-16"`

  - `"ce-project-tags-2026-10-09"`

  - `"efs-2026-10-01"`

  - `"google-managed-data-controls-2026-09-01"`

  - `"mcp-client-2026-11-21"`

  - `"platform-efs-attestation-2026-11-05"`

  - `"resumption-2026-10-08"`

  - `"thinking-display-titles-2026-12-01"`

  - `"user-profiles-billing-2026-10-01"`

#### Body parameters

- `reason: optional string or null`

  Optional free-text reason for the rotation, recorded for audit.

  maxLength: 1024

#### Returns

- `BetaOrganizationTunnelToken object`

  - `type: "tunnel_token"`

    Object type. Always `tunnel_token` for Tunnel Tokens.

    default: tunnel_token

  - `id: string`

    Stable identifier for the current token value. Changes when the token is
    rotated.

  - `tunnel_token: string`

    The tunnel's connection token.

#### Errors

Any method can also return the general [HTTP errors](https://platform.claude.com/docs/en/api/errors?sdk=http).

Each code below is the value of `error.details.error_code` in the response body.

- `sandbox_egress_restricted` (HTTP status 403)

  The request came from a Claude sandbox with restricted network access, and such sandboxes cannot make this request. Send it from outside the sandbox, or from a sandbox with unrestricted network access.

#### Example

```bash
curl https://api.anthropic.com/v1/organizations/tunnels/$TUNNEL_ID/rotate_token \
    -X POST \
    -H 'anthropic-version: 2026-10-21' \
    -H 'anthropic-beta: mcp-tunnels-2026-05-19' \
    -H "Authorization: Bearer $ANTHROPIC_API_KEY"
```

##### Response (200)

```json
{
  "id": "ttkn_bb97000eaec162831399ca9b6684a4fdf5be49ace5683057b017aab5c87e19e0",
  "tunnel_token": "eyJhIjoiRVhBTVBMRSIsInQiOiJFWEFNUExFIiwicyI6IkVYQU1QTEUifQ==",
  "type": "tunnel_token"
}
```
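
The example above omits the optional `reason`. This is a minimal sketch of sending one, assuming control characters such as newlines can safely be flattened to spaces. The `rotate_tunnel_token` helper is hypothetical.

```bash
# Hypothetical helper: rotate a tunnel's token and record a reason.
rotate_tunnel_token() {
  reason=$2
  # Enforce the documented maxLength (some shells count bytes, not characters).
  if [ "${#reason}" -gt 1024 ]; then
    echo 'reason exceeds 1024 characters' >&2
    return 1
  fi

  # Assumption: control characters may become spaces. Backslashes and double
  # quotes are escaped so the value is a valid JSON string.
  escaped=$(printf '%s' "$reason" | tr '[:cntrl:]' ' ' | sed 's/\\/\\\\/g; s/"/\\"/g')

  # -d makes curl send a POST request with this body.
  curl -fsS "https://api.anthropic.com/v1/organizations/tunnels/$1/rotate_token" \
    -H 'Content-Type: application/json' \
    -H 'anthropic-version: 2026-10-21' \
    -H 'anthropic-beta: mcp-tunnels-2026-05-19' \
    -H "Authorization: Bearer $ANTHROPIC_API_KEY" \
    -d "{\"reason\": \"$escaped\"}"
}
```

For example, `rotate_tunnel_token "$TUNNEL_ID" 'scheduled rotation'` prints the new token object. Update each connector's stored token before it next restarts.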

## Organization › MCP Tunnels › Tunnel Certificates

### Create Tunnel Certificate

**POST** `/v1/organizations/tunnels/{tunnel_id}/certificates`

**Deprecated.** This Admin API endpoint is superseded by `/v1/tunnels` on the Claude API and will be removed after a migration window. New integrations should use [`/v1/tunnels`](https://platform.claude.com/docs/en/api/beta/tunnels?sdk=http) with the `anthropic-beta: mcp-tunnels-2026-06-22` header and a WIF token carrying the `workspace:manage_tunnels` scope. Existing integrations continue to work with the `mcp-tunnels-2026-05-19` header and `org:manage_tunnels` scope during the migration window.

Register a public CA certificate for the tunnel.

Anthropic verifies the gateway's server certificate against this CA
when it terminates the inner TLS session. The `ca_certificate_pem`
value must contain exactly one X.509 certificate and no private-key
material. A tunnel holds at most two non-archived certificates.

#### Path parameters

- `tunnel_id: string`

  ID of the Tunnel.

#### Headers

- `"anthropic-version": optional string`

  The version of the Claude API you want to use.

  Read more about versioning and our version history [here](https://platform.claude.com/docs/en/api/versioning?sdk=http).

- `"anthropic-beta": array of AnthropicBeta`

  This endpoint is in beta: requests must send `mcp-tunnels-2026-05-19` in this header.

  - `string`

  - `"computer-use-2024-10-22"`

  - `"computer-use-2025-01-24"`

  - `"output-128k-2025-02-19"`

  - `"mcp-client-2025-04-04"`

  - `"mcp-client-2025-11-20"`

  - `"dev-full-thinking-2025-05-14"`

  - `"interleaved-thinking-2025-05-14"`

  - `"code-execution-2025-05-22"`

  - `"context-1m-2025-08-07"`

  - `"context-management-2025-06-27"`

  - `"model-context-window-exceeded-2025-08-26"`

  - `"fast-mode-2026-02-01"`

  - `"output-300k-2026-03-24"`

  - `"user-profiles-2026-03-24"`

  - `"user-profiles-2026-08-18"`

  - `"user-profiles-2026-09-04"`

  - `"advisor-tool-2026-03-01"`

  - `"managed-agents-2026-04-01"`

  - `"dreaming-2026-04-21"`

  - `"thinking-token-count-2026-05-13"`

  - `"server-side-fallback-2026-06-01"`

  - `"server-side-fallback-2026-07-01"`

  - `"fallback-credit-2026-06-01"`

  - `"fallback-credit-2026-07-01"`

  - `"agent-memory-2026-07-22"`

  - `"mid-conversation-tool-changes-2026-07-01"`

  - `"compact-2026-01-12"`

  - `"computer-use-2025-11-24"`

  - `"mcp-tunnels-2026-06-22"`

  - `"structured-outputs-2025-11-13"`

  - `"task-budgets-2026-03-13"`

  - `"thinking-display-updates-2026-08-18"`

  - `"mid-conversation-output-config-2026-07-01"`

  - `"thinking-binding-controls-2026-08-01"`

  - `"mid-conversation-system-clear-at-2026-08-21"`

  - `"compact-2026-09-04"`

  - `"inline-tools-2026-09-15"`

  - `"mcp-client-2026-09-15"`

  - `"ce-plugins-2026-09-01"`

  - `"spend-limit-reads-2026-09-26"`

  - `"telemetry-destinations-2026-08-11"`

  - `"webhooks-2026-10-07"`

  - `"admin-user-sign-out-2026-10-08"`

  - `"message-threads-2026-08-12"`

  - `"analytics-usage-cost-2026-08-24"`

  - `"experimental-claude-tag-2026-10-21"`

  - `"admin-ip-allowlist-2026-10-22"`

  - `"ce-claude-code-managed-settings-2026-10-06"`

  - `"ce-connectors-2026-09-16"`

  - `"ce-project-tags-2026-10-09"`

  - `"efs-2026-10-01"`

  - `"google-managed-data-controls-2026-09-01"`

  - `"mcp-client-2026-11-21"`

  - `"platform-efs-attestation-2026-11-05"`

  - `"resumption-2026-10-08"`

  - `"thinking-display-titles-2026-12-01"`

  - `"user-profiles-billing-2026-10-01"`

#### Body parameters

- `ca_certificate_pem: string`

  PEM-encoded X.509 CA certificate. Must contain exactly one certificate and
  no private-key material.

  maxLength: 8192
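
PEM line breaks must be escaped as `\n` inside the JSON string. This is a minimal sketch that checks the constraints above locally before registering a certificate from a file, assuming standard `BEGIN CERTIFICATE` and `PRIVATE KEY` markers. The `register_ca_certificate` helper is hypothetical, and the server still performs its own validation.

```bash
# Hypothetical helper: validate a PEM file and register it on a tunnel.
register_ca_certificate() {
  pem_file=$2
  if [ "$(grep -c -e '-----BEGIN CERTIFICATE-----' "$pem_file")" -ne 1 ]; then
    echo 'expected exactly one certificate' >&2
    return 1
  fi
  # Assumption: private keys are labeled with the usual "PRIVATE KEY" marker.
  if grep -q 'PRIVATE KEY' "$pem_file"; then
    echo 'refusing to send private-key material' >&2
    return 1
  fi

  # Keep only the certificate block and drop carriage returns.
  block=$(tr -d '\r' < "$pem_file" |
    sed -n '/-----BEGIN CERTIFICATE-----/,/-----END CERTIFICATE-----/p')
  # The trailing newline added below counts toward the 8192 limit.
  if [ "${#block}" -ge 8192 ]; then
    echo 'certificate exceeds 8192 characters' >&2
    return 1
  fi

  # Replace each line break with a literal \n for the JSON string.
  pem=$(printf '%s\n' "$block" | awk '{ printf "%s\\n", $0 }')
  curl -fsS "https://api.anthropic.com/v1/organizations/tunnels/$1/certificates" \
    -H 'Content-Type: application/json' \
    -H 'anthropic-version: 2026-10-21' \
    -H 'anthropic-beta: mcp-tunnels-2026-05-19' \
    -H "Authorization: Bearer $ANTHROPIC_API_KEY" \
    -d "{\"ca_certificate_pem\": \"$pem\"}"
}
```

For example, `register_ca_certificate "$TUNNEL_ID" ./ca.pem`, where `ca.pem` is a hypothetical file name.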

#### Returns

- `BetaOrganizationTunnelCertificate object`

  - `type: "tunnel_certificate"`

    Object type. Always `tunnel_certificate` for Tunnel Certificates.

    default: tunnel_certificate

  - `id: string`

    ID of the Tunnel Certificate.

  - `archived_at: string or null`

    RFC 3339 datetime string indicating when the certificate was archived, or
    `null` if it is not archived.

    format: date-time

  - `created_at: string`

    RFC 3339 datetime string indicating when the certificate was registered.

    format: date-time

  - `expires_at: string or null`

    RFC 3339 datetime string indicating when the certificate expires, or
    `null` if it does not expire.

    format: date-time

  - `fingerprint: string`

    The certificate's SHA-256 fingerprint, as a lowercase hex string.

  - `tunnel_id: string`

    ID of the Tunnel this certificate is registered against.

#### Errors

Any method can also return the general [HTTP errors](https://platform.claude.com/docs/en/api/errors?sdk=http).

Each code below is the value of `error.details.error_code` in the response body.

- `sandbox_egress_restricted` (HTTP status 403)

  The request came from a Claude sandbox with restricted network access, and such sandboxes cannot make this request. Send it from outside the sandbox, or from a sandbox with unrestricted network access.

#### Example

```bash
curl https://api.anthropic.com/v1/organizations/tunnels/$TUNNEL_ID/certificates \
    -H 'Content-Type: application/json' \
    -H 'anthropic-version: 2026-10-21' \
    -H 'anthropic-beta: mcp-tunnels-2026-05-19' \
    -H "Authorization: Bearer $ANTHROPIC_API_KEY" \
    -d '{
          "ca_certificate_pem": "-----BEGIN CERTIFICATE-----\nMIIBexampleEXAMPLEexampleEXAMPLEexampleEXAMPLEexampleEXAMPLEexa\n...illustrative placeholder, not a real certificate...\n-----END CERTIFICATE-----\n"
        }'
```

##### Response (200)

```json
{
  "id": "tcrt_01JmWq4ZxnBvR7tKpY2sLdH9",
  "archived_at": "2024-11-01T23:59:27.427722Z",
  "created_at": "2024-10-30T23:58:27.427722Z",
  "expires_at": "2024-10-30T23:58:27.427722Z",
  "fingerprint": "9f86d081884c7d659a2feaa0c55ad015a3bf4f1b2b0b822cd15d6c15b0f00a08",
  "tunnel_id": "tnl_01Hx9Kp2RtQvMn3sWbYdLcF8",
  "type": "tunnel_certificate"
}
```
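
The returned `fingerprint` can be compared with a locally computed value to confirm which certificate was registered. This is a minimal sketch, assuming the fingerprint follows the common convention of hashing the certificate's DER bytes and that GNU coreutils is available. The `pem_fingerprint` helper is hypothetical.

```bash
# Hypothetical helper: print the lowercase hex SHA-256 of a PEM certificate.
# Assumption: the fingerprint is computed over the DER encoding, which is the
# Base64-decoded content between the PEM markers.
pem_fingerprint() {
  tr -d '\r' < "$1" |
    sed -n '/-----BEGIN CERTIFICATE-----/,/-----END CERTIFICATE-----/p' |
    sed '/^-----/d' |
    base64 -d |
    sha256sum |
    cut -d ' ' -f 1
}
```

For example, `pem_fingerprint ./ca.pem` (a hypothetical file name) should print the same string as `fingerprint` if the assumption holds.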

### List Tunnel Certificates

**GET** `/v1/organizations/tunnels/{tunnel_id}/certificates`

**Deprecated.** This Admin API endpoint is superseded by `/v1/tunnels` on the Claude API and will be removed after a migration window. New integrations should use [`/v1/tunnels`](https://platform.claude.com/docs/en/api/beta/tunnels?sdk=http) with the `anthropic-beta: mcp-tunnels-2026-06-22` header and a WIF token carrying the `workspace:manage_tunnels` scope. Existing integrations continue to work with the `mcp-tunnels-2026-05-19` header and `org:manage_tunnels` scope during the migration window.

List the certificates registered on a tunnel.

Archived certificates are excluded unless `include_archived` is `true`.

#### Path parameters

- `tunnel_id: string`

  ID of the Tunnel.

#### Query parameters

- `include_archived: optional boolean`

  Include archived certificates in the results. Archived certificates are
  excluded by default.

  default: false

- `limit: optional number`

  Maximum number of certificates to return.

  default: 20, minimum: 1, maximum: 1000

- `page: optional string`

  Pagination cursor. A tunnel has at most two non-archived certificates, so
  this list is not paginated.

#### Headers

- `"anthropic-version": optional string`

  The version of the Claude API you want to use.

  Read more about versioning and our version history [here](https://platform.claude.com/docs/en/api/versioning?sdk=http).

- `"anthropic-beta": array of AnthropicBeta`

  This endpoint is in beta: requests must send `mcp-tunnels-2026-05-19` in this header.

  - `string`

  - `"computer-use-2024-10-22"`

  - `"computer-use-2025-01-24"`

  - `"output-128k-2025-02-19"`

  - `"mcp-client-2025-04-04"`

  - `"mcp-client-2025-11-20"`

  - `"dev-full-thinking-2025-05-14"`

  - `"interleaved-thinking-2025-05-14"`

  - `"code-execution-2025-05-22"`

  - `"context-1m-2025-08-07"`

  - `"context-management-2025-06-27"`

  - `"model-context-window-exceeded-2025-08-26"`

  - `"fast-mode-2026-02-01"`

  - `"output-300k-2026-03-24"`

  - `"user-profiles-2026-03-24"`

  - `"user-profiles-2026-08-18"`

  - `"user-profiles-2026-09-04"`

  - `"advisor-tool-2026-03-01"`

  - `"managed-agents-2026-04-01"`

  - `"dreaming-2026-04-21"`

  - `"thinking-token-count-2026-05-13"`

  - `"server-side-fallback-2026-06-01"`

  - `"server-side-fallback-2026-07-01"`

  - `"fallback-credit-2026-06-01"`

  - `"fallback-credit-2026-07-01"`

  - `"agent-memory-2026-07-22"`

  - `"mid-conversation-tool-changes-2026-07-01"`

  - `"compact-2026-01-12"`

  - `"computer-use-2025-11-24"`

  - `"mcp-tunnels-2026-06-22"`

  - `"structured-outputs-2025-11-13"`

  - `"task-budgets-2026-03-13"`

  - `"thinking-display-updates-2026-08-18"`

  - `"mid-conversation-output-config-2026-07-01"`

  - `"thinking-binding-controls-2026-08-01"`

  - `"mid-conversation-system-clear-at-2026-08-21"`

  - `"compact-2026-09-04"`

  - `"inline-tools-2026-09-15"`

  - `"mcp-client-2026-09-15"`

  - `"ce-plugins-2026-09-01"`

  - `"spend-limit-reads-2026-09-26"`

  - `"telemetry-destinations-2026-08-11"`

  - `"webhooks-2026-10-07"`

  - `"admin-user-sign-out-2026-10-08"`

  - `"message-threads-2026-08-12"`

  - `"analytics-usage-cost-2026-08-24"`

  - `"experimental-claude-tag-2026-10-21"`

  - `"admin-ip-allowlist-2026-10-22"`

  - `"ce-claude-code-managed-settings-2026-10-06"`

  - `"ce-connectors-2026-09-16"`

  - `"ce-project-tags-2026-10-09"`

  - `"efs-2026-10-01"`

  - `"google-managed-data-controls-2026-09-01"`

  - `"mcp-client-2026-11-21"`

  - `"platform-efs-attestation-2026-11-05"`

  - `"resumption-2026-10-08"`

  - `"thinking-display-titles-2026-12-01"`

  - `"user-profiles-billing-2026-10-01"`

#### Returns

- `data: array of BetaOrganizationTunnelCertificate`

  - `type: "tunnel_certificate"`

    Object type. Always `tunnel_certificate` for Tunnel Certificates.

    default: tunnel_certificate

  - `id: string`

    ID of the Tunnel Certificate.

  - `archived_at: string or null`

    RFC 3339 datetime string indicating when the certificate was archived, or
    `null` if it is not archived.

    format: date-time

  - `created_at: string`

    RFC 3339 datetime string indicating when the certificate was registered.

    format: date-time

  - `expires_at: string or null`

    RFC 3339 datetime string indicating when the certificate expires, or
    `null` if it does not expire.

    format: date-time

  - `fingerprint: string`

    The certificate's SHA-256 fingerprint, as a lowercase hex string.

  - `tunnel_id: string`

    ID of the Tunnel this certificate is registered against.

- `next_page: string or null`

  Opaque cursor for the next page, or `null` if there are no more results.

#### Errors

Any method can also return the general [HTTP errors](https://platform.claude.com/docs/en/api/errors?sdk=http).

Each code below is the value of `error.details.error_code` in the response body.

- `sandbox_egress_restricted` (HTTP status 403)

  The request came from a Claude sandbox with restricted network access, and such sandboxes cannot make this request. Send it from outside the sandbox, or from a sandbox with unrestricted network access.

#### Example

```bash
curl https://api.anthropic.com/v1/organizations/tunnels/$TUNNEL_ID/certificates \
    -H 'anthropic-version: 2026-10-21' \
    -H 'anthropic-beta: mcp-tunnels-2026-05-19' \
    -H "Authorization: Bearer $ANTHROPIC_API_KEY"
```

##### Response (200)

```json
{
  "data": [
    {
      "id": "tcrt_01JmWq4ZxnBvR7tKpY2sLdH9",
      "archived_at": "2024-11-01T23:59:27.427722Z",
      "created_at": "2024-10-30T23:58:27.427722Z",
      "expires_at": "2024-10-30T23:58:27.427722Z",
      "fingerprint": "9f86d081884c7d659a2feaa0c55ad015a3bf4f1b2b0b822cd15d6c15b0f00a08",
      "tunnel_id": "tnl_01Hx9Kp2RtQvMn3sWbYdLcF8",
      "type": "tunnel_certificate"
    }
  ],
  "next_page": "page_MjAyNS0wNS0xNFQwMDowMDowMFo="
}
```
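
Since a tunnel holds at most two non-archived certificates, listing them shows whether there is room for another. This is a minimal sketch, assuming the string `"tunnel_certificate"` appears exactly once per item in `data`. The `list_certificates` and `free_certificate_slots` helpers are hypothetical.

```bash
# Hypothetical helper: list certificates. The second argument sets
# include_archived and defaults to false.
list_certificates() {
  curl -fsS \
    "https://api.anthropic.com/v1/organizations/tunnels/$1/certificates?include_archived=${2:-false}" \
    -H 'anthropic-version: 2026-10-21' \
    -H 'anthropic-beta: mcp-tunnels-2026-05-19' \
    -H "Authorization: Bearer $ANTHROPIC_API_KEY"
}

# Hypothetical helper: print how many more certificates the tunnel can hold.
free_certificate_slots() {
  response=$(list_certificates "$1" false) || return 1
  # Assumption: each item contributes one "tunnel_certificate" type value.
  active=$(printf '%s\n' "$response" |
    awk '{ n += gsub(/"tunnel_certificate"/, "") } END { print n + 0 }')
  echo $((2 - active))
}
```

Use `list_certificates "$TUNNEL_ID" true` to include archived certificates as well.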

### Get Tunnel Certificate

**GET** `/v1/organizations/tunnels/{tunnel_id}/certificates/{certificate_id}`

**Deprecated.** This Admin API endpoint is superseded by `/v1/tunnels` on the Claude API and will be removed after a migration window. New integrations should use [`/v1/tunnels`](https://platform.claude.com/docs/en/api/beta/tunnels?sdk=http) with the `anthropic-beta: mcp-tunnels-2026-06-22` header and a WIF token carrying the `workspace:manage_tunnels` scope. Existing integrations continue to work with the `mcp-tunnels-2026-05-19` header and `org:manage_tunnels` scope during the migration window.

Retrieve one of a tunnel's registered certificates by its ID.

#### Path parameters

- `tunnel_id: string`

  ID of the Tunnel.

- `certificate_id: string`

  ID of the Tunnel Certificate.

#### Headers

- `"anthropic-version": optional string`

  The version of the Claude API you want to use.

  Read more about versioning and our version history [here](https://platform.claude.com/docs/en/api/versioning?sdk=http).

- `"anthropic-beta": array of AnthropicBeta`

  This endpoint is in beta: requests must send `mcp-tunnels-2026-05-19` in this header.

  - `string`

  - `"computer-use-2024-10-22"`

  - `"computer-use-2025-01-24"`

  - `"output-128k-2025-02-19"`

  - `"mcp-client-2025-04-04"`

  - `"mcp-client-2025-11-20"`

  - `"dev-full-thinking-2025-05-14"`

  - `"interleaved-thinking-2025-05-14"`

  - `"code-execution-2025-05-22"`

  - `"context-1m-2025-08-07"`

  - `"context-management-2025-06-27"`

  - `"model-context-window-exceeded-2025-08-26"`

  - `"fast-mode-2026-02-01"`

  - `"output-300k-2026-03-24"`

  - `"user-profiles-2026-03-24"`

  - `"user-profiles-2026-08-18"`

  - `"user-profiles-2026-09-04"`

  - `"advisor-tool-2026-03-01"`

  - `"managed-agents-2026-04-01"`

  - `"dreaming-2026-04-21"`

  - `"thinking-token-count-2026-05-13"`

  - `"server-side-fallback-2026-06-01"`

  - `"server-side-fallback-2026-07-01"`

  - `"fallback-credit-2026-06-01"`

  - `"fallback-credit-2026-07-01"`

  - `"agent-memory-2026-07-22"`

  - `"mid-conversation-tool-changes-2026-07-01"`

  - `"compact-2026-01-12"`

  - `"computer-use-2025-11-24"`

  - `"mcp-tunnels-2026-06-22"`

  - `"structured-outputs-2025-11-13"`

  - `"task-budgets-2026-03-13"`

  - `"thinking-display-updates-2026-08-18"`

  - `"mid-conversation-output-config-2026-07-01"`

  - `"thinking-binding-controls-2026-08-01"`

  - `"mid-conversation-system-clear-at-2026-08-21"`

  - `"compact-2026-09-04"`

  - `"inline-tools-2026-09-15"`

  - `"mcp-client-2026-09-15"`

  - `"ce-plugins-2026-09-01"`

  - `"spend-limit-reads-2026-09-26"`

  - `"telemetry-destinations-2026-08-11"`

  - `"webhooks-2026-10-07"`

  - `"admin-user-sign-out-2026-10-08"`

  - `"message-threads-2026-08-12"`

  - `"analytics-usage-cost-2026-08-24"`

  - `"experimental-claude-tag-2026-10-21"`

  - `"admin-ip-allowlist-2026-10-22"`

  - `"ce-claude-code-managed-settings-2026-10-06"`

  - `"ce-connectors-2026-09-16"`

  - `"ce-project-tags-2026-10-09"`

  - `"efs-2026-10-01"`

  - `"google-managed-data-controls-2026-09-01"`

  - `"mcp-client-2026-11-21"`

  - `"platform-efs-attestation-2026-11-05"`

  - `"resumption-2026-10-08"`

  - `"thinking-display-titles-2026-12-01"`

  - `"user-profiles-billing-2026-10-01"`

#### Returns

- `BetaOrganizationTunnelCertificate object`

  - `type: "tunnel_certificate"`

    Object type. Always `tunnel_certificate` for Tunnel Certificates.

    default: tunnel_certificate

  - `id: string`

    ID of the Tunnel Certificate.

  - `archived_at: string or null`

    RFC 3339 datetime string indicating when the certificate was archived, or
    `null` if it is not archived.

    format: date-time

  - `created_at: string`

    RFC 3339 datetime string indicating when the certificate was registered.

    format: date-time

  - `expires_at: string or null`

    RFC 3339 datetime string indicating when the certificate expires, or
    `null` if it does not expire.

    format: date-time

  - `fingerprint: string`

    The certificate's SHA-256 fingerprint, as a lowercase hex string.

  - `tunnel_id: string`

    ID of the Tunnel this certificate is registered against.

#### Errors

Any method can also return the general [HTTP errors](https://platform.claude.com/docs/en/api/errors?sdk=http).

Each code below is the value of `error.details.error_code` in the response body.

- `sandbox_egress_restricted` (HTTP status 403)

  The request came from a Claude sandbox with restricted network access, and such sandboxes cannot make this request. Send it from outside the sandbox, or from a sandbox with unrestricted network access.

#### Example

```bash
curl https://api.anthropic.com/v1/organizations/tunnels/$TUNNEL_ID/certificates/$CERTIFICATE_ID \
    -H 'anthropic-version: 2026-10-21' \
    -H 'anthropic-beta: mcp-tunnels-2026-05-19' \
    -H "Authorization: Bearer $ANTHROPIC_API_KEY"
```

##### Response (200)

```json
{
  "id": "tcrt_01JmWq4ZxnBvR7tKpY2sLdH9",
  "archived_at": "2024-11-01T23:59:27.427722Z",
  "created_at": "2024-10-30T23:58:27.427722Z",
  "expires_at": "2024-10-30T23:58:27.427722Z",
  "fingerprint": "9f86d081884c7d659a2feaa0c55ad015a3bf4f1b2b0b822cd15d6c15b0f00a08",
  "tunnel_id": "tnl_01Hx9Kp2RtQvMn3sWbYdLcF8",
  "type": "tunnel_certificate"
}
```
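
The `archived_at` and `expires_at` fields together indicate whether a certificate is still usable. This is a minimal sketch, assuming timestamps are returned in UTC with a `Z` suffix as in the response above. The `certificate_state` helper and its labels are hypothetical.

```bash
# Hypothetical helper: print "archived", "expired", or "active".
certificate_state() {
  response=$(curl -fsS \
    "https://api.anthropic.com/v1/organizations/tunnels/$1/certificates/$2" \
    -H 'anthropic-version: 2026-10-21' \
    -H 'anthropic-beta: mcp-tunnels-2026-05-19' \
    -H "Authorization: Bearer $ANTHROPIC_API_KEY") || return 1

  # A quoted value (rather than null) means the certificate is archived.
  if printf '%s\n' "$response" | grep -q '"archived_at"[[:space:]]*:[[:space:]]*"'; then
    echo archived
    return 0
  fi

  # An empty result means expires_at is null, so the certificate does not expire.
  expires_at=$(printf '%s\n' "$response" |
    sed -n 's/.*"expires_at"[[:space:]]*:[[:space:]]*"\([^"]*\)".*/\1/p')
  if [ -n "$expires_at" ]; then
    # Assumption: UTC. Reduce both times to YYYYMMDDHHMMSS and compare as integers.
    expiry=$(printf '%s' "$expires_at" | cut -c1-19 | tr -cd '0-9')
    if [ "$expiry" -le "$(date -u +%Y%m%d%H%M%S)" ]; then
      echo expired
      return 0
    fi
  fi
  echo active
}
```

For example, `certificate_state "$TUNNEL_ID" "$CERTIFICATE_ID"`.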

### Archive Tunnel Certificate

**POST** `/v1/organizations/tunnels/{tunnel_id}/certificates/{certificate_id}/archive`

**Deprecated.** This Admin API endpoint is superseded by `/v1/tunnels` on the Claude API and will be removed after a migration window. New integrations should use [`/v1/tunnels`](https://platform.claude.com/docs/en/api/beta/tunnels?sdk=http) with the `anthropic-beta: mcp-tunnels-2026-06-22` header and a WIF token carrying the `workspace:manage_tunnels` scope. Existing integrations continue to work with the `mcp-tunnels-2026-05-19` header and `org:manage_tunnels` scope during the migration window.

Archive a certificate, removing it from the set Anthropic trusts for this tunnel.

The certificate record is retained. Archiving the last non-archived
certificate is permitted; the tunnel rejects MCP traffic until a new
certificate is added.
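
To avoid a period with no trusted certificate, one approach is to register the new CA first and archive the old one last. This is a minimal sketch, assuming the tunnel currently has one non-archived certificate and the PEM file contains only the certificate block. The `replace_certificate` helper and the gateway switch command are hypothetical.

```bash
# Hypothetical helper: add a new CA, run a caller-supplied command, then
# archive the old certificate. Stops at the first failure.
# Usage: replace_certificate TUNNEL_ID NEW_PEM OLD_CERT_ID COMMAND [ARGS...]
replace_certificate() {
  base="https://api.anthropic.com/v1/organizations/tunnels/$1/certificates"
  new_pem=$2
  old_id=$3
  shift 3

  # Assumption: the file holds only the PEM block. Escape line breaks for JSON.
  pem=$(awk '{ sub(/\r$/, ""); printf "%s\\n", $0 }' "$new_pem") || return 1

  # Step 1: register the new CA alongside the old one.
  curl -fsS "$base" \
    -H 'Content-Type: application/json' \
    -H 'anthropic-version: 2026-10-21' \
    -H 'anthropic-beta: mcp-tunnels-2026-05-19' \
    -H "Authorization: Bearer $ANTHROPIC_API_KEY" \
    -d "{\"ca_certificate_pem\": \"$pem\"}" > /dev/null || return 1

  # Step 2: run the hypothetical command that switches the gateway's certificate.
  "$@" || return 1

  # Step 3: archive the old certificate.
  curl -fsS "$base/$old_id/archive" \
    -X POST \
    -H 'Content-Length: 0' \
    -H 'anthropic-version: 2026-10-21' \
    -H 'anthropic-beta: mcp-tunnels-2026-05-19' \
    -H "Authorization: Bearer $ANTHROPIC_API_KEY"
}
```

For example, `replace_certificate "$TUNNEL_ID" ./new-ca.pem "$CERTIFICATE_ID" ./switch-gateway.sh`, where both file names are hypothetical. If registration or the switch fails, the old certificate stays trusted.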

#### Path parameters

- `tunnel_id: string`

  ID of the Tunnel.

- `certificate_id: string`

  ID of the Tunnel Certificate.

#### Headers

- `"anthropic-version": optional string`

  The version of the Claude API you want to use.

  Read more about versioning and our version history [here](https://platform.claude.com/docs/en/api/versioning?sdk=http).

- `"anthropic-beta": array of AnthropicBeta`

  This endpoint is in beta: requests must send `mcp-tunnels-2026-05-19` in this header.

  - `string`

  - `"computer-use-2024-10-22"`

  - `"computer-use-2025-01-24"`

  - `"output-128k-2025-02-19"`

  - `"mcp-client-2025-04-04"`

  - `"mcp-client-2025-11-20"`

  - `"dev-full-thinking-2025-05-14"`

  - `"interleaved-thinking-2025-05-14"`

  - `"code-execution-2025-05-22"`

  - `"context-1m-2025-08-07"`

  - `"context-management-2025-06-27"`

  - `"model-context-window-exceeded-2025-08-26"`

  - `"fast-mode-2026-02-01"`

  - `"output-300k-2026-03-24"`

  - `"user-profiles-2026-03-24"`

  - `"user-profiles-2026-08-18"`

  - `"user-profiles-2026-09-04"`

  - `"advisor-tool-2026-03-01"`

  - `"managed-agents-2026-04-01"`

  - `"dreaming-2026-04-21"`

  - `"thinking-token-count-2026-05-13"`

  - `"server-side-fallback-2026-06-01"`

  - `"server-side-fallback-2026-07-01"`

  - `"fallback-credit-2026-06-01"`

  - `"fallback-credit-2026-07-01"`

  - `"agent-memory-2026-07-22"`

  - `"mid-conversation-tool-changes-2026-07-01"`

  - `"compact-2026-01-12"`

  - `"computer-use-2025-11-24"`

  - `"mcp-tunnels-2026-06-22"`

  - `"structured-outputs-2025-11-13"`

  - `"task-budgets-2026-03-13"`

  - `"thinking-display-updates-2026-08-18"`

  - `"mid-conversation-output-config-2026-07-01"`

  - `"thinking-binding-controls-2026-08-01"`

  - `"mid-conversation-system-clear-at-2026-08-21"`

  - `"compact-2026-09-04"`

  - `"inline-tools-2026-09-15"`

  - `"mcp-client-2026-09-15"`

  - `"ce-plugins-2026-09-01"`

  - `"spend-limit-reads-2026-09-26"`

  - `"telemetry-destinations-2026-08-11"`

  - `"webhooks-2026-10-07"`

  - `"admin-user-sign-out-2026-10-08"`

  - `"message-threads-2026-08-12"`

  - `"analytics-usage-cost-2026-08-24"`

  - `"experimental-claude-tag-2026-10-21"`

  - `"admin-ip-allowlist-2026-10-22"`

  - `"ce-claude-code-managed-settings-2026-10-06"`

  - `"ce-connectors-2026-09-16"`

  - `"ce-project-tags-2026-10-09"`

  - `"efs-2026-10-01"`

  - `"google-managed-data-controls-2026-09-01"`

  - `"mcp-client-2026-11-21"`

  - `"platform-efs-attestation-2026-11-05"`

  - `"resumption-2026-10-08"`

  - `"thinking-display-titles-2026-12-01"`

  - `"user-profiles-billing-2026-10-01"`

#### Returns

- `BetaOrganizationTunnelCertificate object`

  - `type: "tunnel_certificate"`

    Object type. Always `tunnel_certificate` for Tunnel Certificates.

    default: tunnel_certificate

  - `id: string`

    ID of the Tunnel Certificate.

  - `archived_at: string or null`

    RFC 3339 datetime string indicating when the certificate was archived, or
    `null` if it is not archived.

    format: date-time

  - `created_at: string`

    RFC 3339 datetime string indicating when the certificate was registered.

    format: date-time

  - `expires_at: string or null`

    RFC 3339 datetime string indicating when the certificate expires, or
    `null` if it does not expire.

    format: date-time

  - `fingerprint: string`

    The certificate's SHA-256 fingerprint, as a lowercase hex string.

  - `tunnel_id: string`

    ID of the Tunnel this certificate is registered against.
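
To confirm which local certificate a record refers to, you can compare its `fingerprint` with one computed from the certificate file. The sketch below assumes the API hashes the DER encoding of the certificate, as `openssl x509 -fingerprint` does; this page does not state that. The helper names are hypothetical.

```bash
# Hypothetical helper: convert openssl output such as
# "sha256 Fingerprint=AB:CD:..." into a lowercase hex string with no colons.
normalize_fingerprint() {
  cut -d '=' -f 2 | tr -d ':' | tr 'A-F' 'a-f'
}

# Hypothetical helper: print the fingerprint of the PEM file given as $1.
# Assumption: the API's fingerprint covers the DER encoding of the certificate.
local_fingerprint() {
  openssl x509 -in "$1" -noout -fingerprint -sha256 | normalize_fingerprint
}
```

For example, `local_fingerprint cert.pem` (a hypothetical file name) prints a string you can compare with the `fingerprint` field.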

#### Errors

Any method can also return the general [HTTP errors](https://platform.claude.com/docs/en/api/errors?sdk=http).

Each code below is the value of `error.details.error_code` in the response body.

- `sandbox_egress_restricted` (HTTP status 403)

  The request came from a Claude sandbox with restricted network access, and such a sandbox is not allowed to make this request. Send it from outside the sandbox, or from a sandbox with unrestricted network access.
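
A script can treat this error separately from other failures by checking both the HTTP status and the error code. This is a minimal sketch that reuses the URL and headers from this endpoint's example request. The function name and its exit codes are hypothetical, and it finds `error_code` with a text match rather than a JSON parser.

```bash
# Hypothetical helper. Usage: archive_certificate TUNNEL_ID CERTIFICATE_ID
# Exit codes (chosen for this sketch): 0 = archived,
# 2 = sandbox_egress_restricted, 1 = any other failure.
archive_certificate() {
  # -w appends the HTTP status code on its own line after the body.
  response=$(curl -sS -X POST \
      "https://api.anthropic.com/v1/organizations/tunnels/$1/certificates/$2/archive" \
      -H 'Content-Length: 0' \
      -H 'anthropic-version: 2026-10-21' \
      -H 'anthropic-beta: mcp-tunnels-2026-05-19' \
      -H "Authorization: Bearer $ANTHROPIC_API_KEY" \
      -w '\n%{http_code}') || return 1
  http_status=$(printf '%s\n' "$response" | tail -n 1)
  body=$(printf '%s\n' "$response" | sed '$d')

  # Text match on the error code; it does not verify the JSON nesting.
  if [ "$http_status" = 403 ] && printf '%s\n' "$body" |
      grep -Eq '"error_code"[[:space:]]*:[[:space:]]*"sandbox_egress_restricted"'; then
    echo 'Blocked by sandbox network restrictions; retry outside the sandbox.' >&2
    return 2
  fi

  # Print the body, then succeed only on HTTP 200.
  printf '%s\n' "$body"
  [ "$http_status" = 200 ]
}
```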

#### Example

```bash
curl https://api.anthropic.com/v1/organizations/tunnels/$TUNNEL_ID/certificates/$CERTIFICATE_ID/archive \
    -X POST \
    -H 'Content-Length: 0' \
    -H 'anthropic-version: 2026-10-21' \
    -H 'anthropic-beta: mcp-tunnels-2026-05-19' \
    -H "Authorization: Bearer $ANTHROPIC_API_KEY"
```

##### Response (200)

```json
{
  "id": "tcrt_01JmWq4ZxnBvR7tKpY2sLdH9",
  "archived_at": "2024-11-01T23:59:27.427722Z",
  "created_at": "2024-10-30T23:58:27.427722Z",
  "expires_at": "2024-10-30T23:58:27.427722Z",
  "fingerprint": "9f86d081884c7d659a2feaa0c55ad015a3bf4f1b2b0b822cd15d6c15b0f00a08",
  "tunnel_id": "tnl_01Hx9Kp2RtQvMn3sWbYdLcF8",
  "type": "tunnel_certificate"
}
```

## Organization › Analytics › Summaries

### Get Activity Summaries

**GET** `/v1/organizations/analytics/summaries`

Get organization-wide activity summaries for a date range.

Returns one entry per day from `starting_date` (inclusive) to `ending_date`
(exclusive) in `data`, using the same `data` / `next_page` envelope as the
other analytics list endpoints. The series is currently returned in full, so
`next_page` is always null.

Data is typically available with a 1-day lag and may be revised by a few
percent over the following days. When `ending_date` is omitted, it defaults
to the day after the most recent available day, so the last entry covers the
most recent available day. The series can be scoped to an RBAC group via
`filter[]=rbac_group_id:{id}`.

Available to organizations on a Claude Enterprise plan. Requires an API key
with the `read:analytics` scope.
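
Because `ending_date` is exclusive, including a given day means sending the day after it. The sketch below converts an inclusive last day into that value. It assumes GNU `date` (the `-d` option differs on BSD and macOS), and the function names are hypothetical.

```bash
# Hypothetical helper: print the UTC date one day after $1 (YYYY-MM-DD).
# Assumption: GNU date is available.
next_day() {
  date -u -d "$1 +1 day" +%F
}

# Hypothetical helper. Usage: get_summaries_through FIRST_DAY LAST_DAY
# Both arguments are inclusive; ending_date is sent as LAST_DAY plus one day.
get_summaries_through() {
  curl -sS -G https://api.anthropic.com/v1/organizations/analytics/summaries \
      -H 'anthropic-version: 2026-10-21' \
      -H "Authorization: Bearer $ANTHROPIC_API_KEY" \
      -d "starting_date=$1" \
      -d "ending_date=$(next_day "$2")"
}
```

For example, `get_summaries_through 2026-09-01 2026-09-30` sends `ending_date=2026-10-01`, which covers all of September.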

#### Query parameters

- `starting_date: string`

  UTC date in YYYY-MM-DD format. Start of the date range (inclusive). Data is typically available with a 1-day lag (varies by query; the error for a too-recent date names the latest available day) and may be revised by a few percent over the following days. No earlier than 2026-01-01.

  format: date

- `ending_date: optional string`

  UTC date in YYYY-MM-DD format. End of the date range (exclusive). Data is typically available with a 1-day lag, so this can be at most today. Today is also the default when the parameter is omitted, so the last entry covers the most recent available day. Data may be revised by a few percent over the following days. The range may span at most 366 days.

  format: date

- `"filter[]": optional array of string`

  Filters as `dimension:value`. Only `rbac_group_id` is supported (e.g. `filter[]=rbac_group_id:{id}`); repeat the parameter to match members of any of the listed groups (OR). The filter scopes the whole day series to members of the matching group(s), re-aggregated from member-level activity. Org-wide seat and invite fields, and the adoption rates derived from them, are null on scoped rows. `rbac_group_id` accepts the tagged ID (`rbac_group_...`, as emitted in responses and by the spend-limits API) or a bare group UUID, and matches users who held the group at any point during each UTC day (time-of-usage attribution). At most 100 entries.

  maxItems: 100

- `limit: optional number`

  Number of results per page (1-1000, default 100). The day series (at most 366 entries) is currently returned in full in a single page, so `limit` does not yet shorten it.

  minimum: 1, maximum: 1000

- `page: optional string`

  Opaque cursor from a previous response's `next_page` field. `next_page` is currently always null, so there is never a cursor to send.
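
Scoping the series to several groups means repeating `filter[]` once per group. A minimal sketch follows; the function name is hypothetical, and the group IDs are whatever tagged IDs or UUIDs your organization uses.

```bash
# Hypothetical helper. Usage: get_group_summaries STARTING_DATE GROUP_ID...
get_group_summaries() {
  starting_date=$1
  shift
  group_count=$#

  # Append one filter[] option per group ID, then drop the original IDs
  # so that only the curl options remain in "$@".
  for group_id in "$@"; do
    set -- "$@" --data-urlencode "filter[]=rbac_group_id:$group_id"
  done
  shift "$group_count"

  curl -sS -G https://api.anthropic.com/v1/organizations/analytics/summaries \
      -H 'anthropic-version: 2026-10-21' \
      -H "Authorization: Bearer $ANTHROPIC_API_KEY" \
      -d "starting_date=$starting_date" \
      "$@"
}
```

Rows in a scoped response have null seat, invite, and adoption-rate fields, so code that reads them should allow for null.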

#### Headers

- `"anthropic-version": optional string`

  The version of the Claude API you want to use.

  Read more about versioning and our version history [here](https://platform.claude.com/docs/en/api/versioning?sdk=http).

#### Returns

- `data: array of BetaAnalyticsSingleDayActivitySummary`

  One entry per day in the requested range, ascending by date.

  - `assigned_seat_count: number or null`

    Number of seats currently assigned to members. Null when the response is scoped to an RBAC group, because seat assignment is org-wide and has no per-group analogue.

  - `cowork_daily_active_user_count: number`

    Number of users with Cowork activity on the requested day.

  - `cowork_monthly_active_user_count: number`

    Number of users with Cowork activity in the 30-day rolling window.

  - `cowork_weekly_active_user_count: number`

    Number of users with Cowork activity in the 7-day rolling window.

  - `daily_active_user_count: number`

    Number of users with token consumption on the requested day.

  - `daily_adoption_rate: number or null`

    Percentage of assigned seats with activity on the requested day (`DAU / assigned_seat_count * 100`). Null when the response is scoped to an RBAC group.

  - `ending_at: string`

    End of the aggregation period (exclusive), UTC midnight in RFC 3339 format (e.g. `2026-01-16T00:00:00Z`).

    format: date-time

  - `monthly_active_user_count: number`

    Number of users with token consumption in the 30-day rolling window.

  - `monthly_adoption_rate: number or null`

    Percentage of assigned seats with activity in the 30-day rolling window (`MAU / assigned_seat_count * 100`). Null when the response is scoped to an RBAC group.

  - `pending_invite_count: number or null`

    Number of pending invitations to join the organization. Null when the response is scoped to an RBAC group.

  - `starting_at: string`

    Start of the aggregation period (inclusive), UTC midnight in RFC 3339 format (e.g. `2026-01-15T00:00:00Z`).

    format: date-time

  - `weekly_active_user_count: number`

    Number of users with token consumption in the 7-day rolling window.

  - `weekly_adoption_rate: number or null`

    Percentage of assigned seats with activity in the 7-day rolling window (`WAU / assigned_seat_count * 100`). Null when the response is scoped to an RBAC group.

  - `chat_cowork_unified_daily_active_user_count: optional number or null`

    Number of users with activity in Chat and Cowork unified on the requested day. Omitted from the response where Chat and Cowork unified is not available.

  - `chat_cowork_unified_monthly_active_user_count: optional number or null`

    Number of users with activity in Chat and Cowork unified in the 28-day rolling window (30 days when the request filters by `rbac_group_id`). Omitted from the response where Chat and Cowork unified is not available.

  - `chat_cowork_unified_weekly_active_user_count: optional number or null`

    Number of users with activity in Chat and Cowork unified in the 7-day rolling window. Omitted from the response where Chat and Cowork unified is not available.

  - `chat_daily_active_user_count: optional number or null`

    Number of users with claude.ai (chat) activity on the requested day. Omitted from the response while the per-product breakdown is not enabled for this organization.

  - `chat_monthly_active_user_count: optional number or null`

    Number of users with claude.ai (chat) activity in the 30-day rolling window. Omitted from the response while the per-product breakdown is not enabled for this organization.

  - `chat_weekly_active_user_count: optional number or null`

    Number of users with claude.ai (chat) activity in the 7-day rolling window. Omitted from the response while the per-product breakdown is not enabled for this organization.

  - `claude_code_daily_active_user_count: optional number or null`

    Number of users with Claude Code activity on the requested day. Omitted from the response while the per-product breakdown is not enabled for this organization.

  - `claude_code_monthly_active_user_count: optional number or null`

    Number of users with Claude Code activity in the 30-day rolling window. Omitted from the response while the per-product breakdown is not enabled for this organization.

  - `claude_code_weekly_active_user_count: optional number or null`

    Number of users with Claude Code activity in the 7-day rolling window. Omitted from the response while the per-product breakdown is not enabled for this organization.

  - `claude_design_daily_active_user_count: optional number or null`

    Number of users with Claude Design activity on the requested day. Omitted from the response while the per-product breakdown is not enabled for this organization.

  - `claude_design_monthly_active_user_count: optional number or null`

    Number of users with Claude Design activity in the 30-day rolling window. Omitted from the response while the per-product breakdown is not enabled for this organization.

  - `claude_design_weekly_active_user_count: optional number or null`

    Number of users with Claude Design activity in the 7-day rolling window. Omitted from the response while the per-product breakdown is not enabled for this organization.

  - `claude_tag_daily_active_user_count: optional number or null`

    Number of Slack users active in Claude Tag on the requested day. Counts distinct Slack users, including users who have not linked a Claude account, so it can exceed `daily_active_user_count` and `assigned_seat_count`. Null on a day with no measured value, when Claude Tag data cannot be read for the request, and when the response is scoped to an RBAC group, because an unlinked user belongs to no group. Omitted from the response on deployments that do not offer Claude Tag reporting.

  - `claude_tag_monthly_active_user_count: optional number or null`

    Number of Slack users active in Claude Tag in the 28-day rolling window. Counts distinct Slack users, including users who have not linked a Claude account, so it can exceed `daily_active_user_count` and `assigned_seat_count`. Null on a day with no measured value, when Claude Tag data cannot be read for the request, and when the response is scoped to an RBAC group, because an unlinked user belongs to no group. Omitted from the response on deployments that do not offer Claude Tag reporting.

  - `claude_tag_weekly_active_user_count: optional number or null`

    Number of Slack users active in Claude Tag in the 7-day rolling window. Counts distinct Slack users, including users who have not linked a Claude account, so it can exceed `daily_active_user_count` and `assigned_seat_count`. Null on a day with no measured value, when Claude Tag data cannot be read for the request, and when the response is scoped to an RBAC group, because an unlinked user belongs to no group. Omitted from the response on deployments that do not offer Claude Tag reporting.

  - `office_agent_daily_active_user_count: optional number or null`

    Number of users with Claude in Office activity on the requested day. Omitted from the response while the per-product breakdown is not enabled for this organization.

  - `office_agent_monthly_active_user_count: optional number or null`

    Number of users with Claude in Office activity in the 30-day rolling window. Omitted from the response while the per-product breakdown is not enabled for this organization.

  - `office_agent_weekly_active_user_count: optional number or null`

    Number of users with Claude in Office activity in the 7-day rolling window. Omitted from the response while the per-product breakdown is not enabled for this organization.

  - `science_daily_active_user_count: optional number or null`

    Number of users with Claude Science activity on the requested day. Omitted from the response while the per-product breakdown is not enabled for this organization.

  - `science_entitled_user_count: optional number or null`

    Number of users with a Claude Science seat entitlement (per-seat RBAC) at the time of the daily snapshot. This is the top of the funnel and is independent of the org-level Claude Science toggle. Null when the response is scoped to an RBAC group, because entitlement is org-wide and has no per-group analogue. Omitted from the response while the per-product breakdown is not enabled for this organization.

  - `science_monthly_active_user_count: optional number or null`

    Number of users with Claude Science activity in the 30-day rolling window. Omitted from the response while the per-product breakdown is not enabled for this organization.

  - `science_weekly_active_user_count: optional number or null`

    Number of users with Claude Science activity in the 7-day rolling window. Omitted from the response while the per-product breakdown is not enabled for this organization.

- `next_page: string or null`

  Opaque cursor for the next page, or null if no more results. Currently always null: the day series is returned in full.
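
The daily, weekly, and monthly adoption rates share one formula: active users divided by `assigned_seat_count`, times 100. The sketch below reproduces it, assuming DAU, WAU, and MAU correspond to the `daily_`, `weekly_`, and `monthly_active_user_count` fields. The function name, the two-decimal rounding, and the handling of zero seats are choices made for this example, and the input numbers are made up.

```bash
# Hypothetical helper. Usage: adoption_rate ACTIVE_USERS ASSIGNED_SEATS
adoption_rate() {
  case "$2" in
    # null: RBAC-scoped rows have no seat count.
    # 0: avoids division by zero (assumption; API behavior is not stated).
    null | 0)
      echo null
      return
      ;;
  esac
  awk -v active="$1" -v seats="$2" \
      'BEGIN { printf "%.2f\n", active / seats * 100 }'
}

adoption_rate 42 120   # prints 35.00
adoption_rate 42 null  # prints null
```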

#### Example

```bash
curl -G https://api.anthropic.com/v1/organizations/analytics/summaries \
    -H 'anthropic-version: 2026-10-21' \
    -H "Authorization: Bearer $ANTHROPIC_API_KEY" \
    -d 'starting_date=2026-09-01'
```

##### Response (200)

```json
{
  "data": [
    {
      "assigned_seat_count": 0,
      "cowork_daily_active_user_count": 0,
      "cowork_monthly_active_user_count": 0,
      "cowork_weekly_active_user_count": 0,
      "daily_active_user_count": 0,
      "daily_adoption_rate": 0,
      "ending_at": "2019-12-27T18:11:19.117Z",
      "monthly_active_user_count": 0,
      "monthly_adoption_rate": 0,
      "pending_invite_count": 0,
      "starting_at": "2019-12-27T18:11:19.117Z",
      "weekly_active_user_count": 0,
      "weekly_adoption_rate": 0,
      "chat_cowork_unified_daily_active_user_count": 0,
      "chat_cowork_unified_monthly_active_user_count": 0,
      "chat_cowork_unified_weekly_active_user_count": 0,
      "chat_daily_active_user_count": 0,
      "chat_monthly_active_user_count": 0,
      "chat_weekly_active_user_count": 0,
      "claude_code_daily_active_user_count": 0,
      "claude_code_monthly_active_user_count": 0,
      "claude_code_weekly_active_user_count": 0,
      "claude_design_daily_active_user_count": 0,
      "claude_design_monthly_active_user_count": 0,
      "claude_design_weekly_active_user_count": 0,
      "claude_tag_daily_active_user_count": 0,
      "claude_tag_monthly_active_user_count": 0,
      "claude_tag_weekly_active_user_count": 0,
      "office_agent_daily_active_user_count": 0,
      "office_agent_monthly_active_user_count": 0,
      "office_agent_weekly_active_user_count": 0,
      "science_daily_active_user_count": 0,
      "science_entitled_user_count": 0,
      "science_monthly_active_user_count": 0,
      "science_weekly_active_user_count": 0
    }
  ],
  "next_page": "next_page"
}
```

## Organization › Analytics › Users

### List User Activity

**GET** `/v1/organizations/analytics/users`

Get per-user activity for a given day, with cursor-based pagination.

Returns activity metrics for each user in the organization, sorted by email
address. Use `group_by[]` for per-RBAC-group aggregates, or `filter[]` to
scope results to specific members, groups, or a chat project. Available
to organizations on a Claude Enterprise plan. Requires an API key with
the `read:analytics` scope.
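
Cursor-based pagination means passing each response's `next_page` value back as `page` until no cursor is returned. The sketch below assumes `next_page` is null on the last page and that the cursor contains no escaped quotes, since it extracts the value with `sed`. The function name is hypothetical.

```bash
# Hypothetical helper. Usage: list_user_activity YYYY-MM-DD
# Prints each page's JSON body in order.
list_user_activity() {
  day=$1
  page=
  while :; do
    # The page parameter is added only once a cursor is known.
    body=$(curl -sS --fail -G https://api.anthropic.com/v1/organizations/analytics/users \
        -H 'anthropic-version: 2026-10-21' \
        -H "Authorization: Bearer $ANTHROPIC_API_KEY" \
        -d "date=$day" \
        -d 'limit=1000' \
        ${page:+--data-urlencode "page=$page"}) || return 1
    printf '%s\n' "$body"

    # Extract a string cursor; a null next_page yields an empty value.
    # Assumption: the cursor contains no escaped quotes.
    page=$(printf '%s\n' "$body" |
        sed -n 's/.*"next_page"[[:space:]]*:[[:space:]]*"\([^"]*\)".*/\1/p')
    [ -n "$page" ] || break
  done
}
```

If `jq` is installed, `jq -r '.next_page // empty'` is a more robust way to read the cursor.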

#### Query parameters

- `date: optional string`

  UTC date in YYYY-MM-DD format. The day to get user activity for. Data is typically available with a 1-day lag (varies by query; the error for a too-recent date names the latest available day) and may be revised by a few percent over the following days. No earlier than 2026-01-01.

  format: date

- `ending_date: optional string`

  UTC date in YYYY-MM-DD format. End of the date range (exclusive); only valid with `starting_date`. Data is typically available with a 1-day lag (varies by query; the error for a too-recent date names the latest available day), so this can be at most today. Today is also the default when the parameter is omitted; the default is resolved once, when the first page is served, and reused for the rest of the pagination sequence. At most 366 days after `starting_date`.

  format: date

- `"filter[]": optional array of string`

  Filters as `dimension:value`, e.g. `filter[]=rbac_group_id:{id}`. Repeat the parameter to add filters: values within one dimension combine with OR, and different dimensions combine with AND. Supported dimensions on this endpoint: `project_id`, `rbac_group_id`, `user_id`. An unsupported dimension returns 400. At most 100 entries.

  Value forms: `project_id` takes a tagged project ID (`claude_proj_...`); `rbac_group_id` takes the tagged ID (`rbac_group_...`, as emitted in responses and by the spend-limits API) or a bare group UUID, and matches users who held the group at any point during each covered UTC day (time-of-usage attribution); `user_id` takes a tagged user ID (`user_...`), as emitted in responses.

  A `project_id` filter limits each member's row to their claude.ai chat activity in that project and cannot be combined with `group_by[]` or an `rbac_group_id` filter. On these rows, every count in `chat_cowork_unified_metrics.sessions` is 0, because sessions are not measured per project. On any day a member sent a chat message in Chat and Cowork unified, all of that member's project activity for the day is counted in `chat_cowork_unified_metrics.chat` instead of `chat_metrics`.

  maxItems: 100

- `"group_by[]": optional array of BetaAnalyticsUserGroupBy`

  Dimensions to break results out by (e.g. `group_by[]=rbac_group_id`). Supported on this endpoint: `rbac_group_id`. Rows are already per-member, so the one supported grouping aggregates them per RBAC group instead. Grouped rows carry the requested dimension values as additional fields and paginate like ungrouped responses via `next_page`; an unsupported dimension returns 400. `rbac_group_id` attributes a user to every group they held at any point during each covered UTC day, so grouped rows are not an exclusive partition and can sum above org-level totals. At most 100 entries.

  maxItems: 100

- `limit: optional number`

  Number of results per page (1-1000, default 100).

  minimum: 1, maximum: 1000

- `order: optional BetaAnalyticsOrder`

  Sort direction: `asc` or `desc`. Defaults to `asc` for the endpoint's sort column and to `desc` when `order_by` names a metric (a top-N ranking). Applies to `order_by`, or to the endpoint's default sort field when `order_by` is omitted.

  - `"asc"`

  - `"desc"`

- `order_by: optional string`

  Sort field. Supported on this endpoint: `email_address`, `chat_cowork_unified_metrics.chat.message_count`, `chat_cowork_unified_metrics.sessions.action_count`, `chat_cowork_unified_metrics.sessions.artifacts_created_count`, `chat_cowork_unified_metrics.sessions.file_edit_count`, `chat_cowork_unified_metrics.sessions.message_count`, `chat_metrics.distinct_skills_used_count`, `chat_metrics.message_count`, `claude_code_metrics.core_metrics.artifacts_created_count`, `claude_code_metrics.core_metrics.commit_count`, `claude_code_metrics.core_metrics.distinct_session_count`, `claude_code_metrics.core_metrics.lines_of_code.added_count`, `claude_code_metrics.core_metrics.lines_of_code.removed_count`, `claude_code_metrics.core_metrics.pull_request_count`, `cowork_metrics.action_count`, `cowork_metrics.artifacts_created_count`, `cowork_metrics.distinct_connectors_used_count`, `cowork_metrics.distinct_plugins_used_count`, `cowork_metrics.distinct_session_count`, `cowork_metrics.file_edit_count`, `cowork_metrics.message_count`, `design_metrics.distinct_projects_used_count`, `design_metrics.distinct_session_count`, `design_metrics.message_count`, `last_activity_date`, `office_metrics.excel.distinct_session_count`, `office_metrics.excel.message_count`, `office_metrics.outlook.distinct_session_count`, `office_metrics.outlook.message_count`, `office_metrics.powerpoint.distinct_session_count`, `office_metrics.powerpoint.message_count`, `office_metrics.word.distinct_session_count`, `office_metrics.word.message_count`, `web_search_count`.

  An unsupported value returns 400. The default is `email_address`. If the request also has `group_by[]`, sending `email_address`, or sending `order` without `order_by`, returns 400. `last_activity_date` can be used only with `starting_date`. The `chat_cowork_unified_metrics` values can be used only where Chat and Cowork unified is available. With a `project_id` filter, the only supported metrics are `chat_metrics.message_count`, `chat_cowork_unified_metrics.chat.message_count`, and `last_activity_date`.

- `page: optional string`

  Opaque cursor from a previous response's `next_page` field.

- `starting_date: optional string`

  UTC date in YYYY-MM-DD format. Start of a date range (inclusive). Use either `date` or `starting_date`, not both.

  Enables rollup mode: one row per entity, aggregated over the whole range. Addable counters are summed across days. A distinct count is never summed where summing could double-count. Depending on the field, its range value is recomputed exactly over the window, approximated (typical error under 2%), null, or a per-day sum that is itself exact (for the creation-event counts, whose per-day values cannot overlap). Each field's description says which applies.

  Data is typically available with a 1-day lag (varies by query; the error for a too-recent date names the latest available day) and may be revised by a few percent over the following days. No earlier than 2026-01-01.

  format: date
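
These parameters combine into two common rollup queries: a top-N ranking of members by one metric, and one row per RBAC group. The sketch below shows both; the function names are hypothetical, and it fetches only the first page.

```bash
# Hypothetical helper: send a GET request with the given query options.
users_request() {
  curl -sS -G https://api.anthropic.com/v1/organizations/analytics/users \
      -H 'anthropic-version: 2026-10-21' \
      -H "Authorization: Bearer $ANTHROPIC_API_KEY" \
      "$@"
}

# Hypothetical helper. Usage: top_users START END METRIC N
# order is omitted because it defaults to desc when order_by names a metric.
top_users() {
  users_request \
      -d "starting_date=$1" \
      -d "ending_date=$2" \
      -d "order_by=$3" \
      -d "limit=$4"
}

# Hypothetical helper. Usage: group_rollup START END
# order is omitted: with group_by[], order without order_by returns 400.
group_rollup() {
  users_request \
      -d "starting_date=$1" \
      -d "ending_date=$2" \
      --data-urlencode 'group_by[]=rbac_group_id'
}
```

For example, `top_users 2026-09-01 2026-10-01 chat_metrics.message_count 10` requests the ten members with the most chat messages in September. Rows from `group_rollup` can overlap, so their sum may exceed org-level totals.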

#### Headers

- `"anthropic-version": optional string`

  The version of the Claude API you want to use.

  Read more about versioning and our version history [here](https://platform.claude.com/docs/en/api/versioning?sdk=http).

#### Returns

- `data: array of BetaAnalyticsUserActivity`

  - `chat_metrics: BetaAnalyticsChatMetrics`

    Claude.ai activity metrics for a single user on a given day.

    - `connectors_used_count: number`

      Number of MCP connector invocations.

    - `distinct_artifacts_created_count: number`

      Number of distinct artifacts created. Exact in date-range mode: a creation belongs to exactly one day, so the per-day counts never overlap and their sum over the window is the exact count of distinct creations in it.

    - `distinct_connectors_used_count: number or null`

      Distinct claude.ai connectors this user used. Excludes calls whose connector could not be identified and all calls from organizations with zero data retention. Approximate (typical error <2%) in date-range mode. Null on aggregated rows where a distinct count cannot be computed.

    - `distinct_conversation_count: number or null`

      Number of distinct conversations the user participated in. Approximate (typical error <2%) in date-range mode. Null on aggregated rows where a distinct count cannot be computed.

    - `distinct_files_uploaded_count: number or null`

      Number of distinct files linked to the user. This includes files they upload and images Claude's tools return while it works, but usually not files Claude delivers to them in Chat. An image or PDF uploaded to a chat while code execution and file creation is on often counts as two files. Long text pasted into Chat usually counts as one file. Approximate (typical error <2%) in date-range mode. Null on aggregated rows where a distinct count cannot be computed.

    - `distinct_projects_created_count: number`

      Number of distinct projects created. Exact in date-range mode: a creation belongs to exactly one day, so the per-day counts never overlap and their sum over the window is the exact count of distinct creations in it.

    - `distinct_projects_used_count: number or null`

      Number of distinct projects used. Approximate (typical error <2%) in date-range mode. Null on aggregated rows where a distinct count cannot be computed.

    - `distinct_shared_artifacts_viewed_count: number or null`

      Number of distinct shared artifacts the user viewed. Approximate (typical error <2%) in date-range mode. Null on aggregated rows where a distinct count cannot be computed.

    - `distinct_skills_used_count: number or null`

      Number of distinct skills used. Approximate (typical error <2%) in date-range mode. Null on aggregated rows where a distinct count cannot be computed.

    - `message_count: number`

      Number of messages sent.

    - `shared_conversations_viewed_count: number`

      Number of times the user opened a shared conversation in a project.

    - `thinking_message_count: number`

      Number of messages that used extended thinking.

  - `claude_apps_tagged_request_count: number or null`

    Number of the user's requests to Claude models that ran under a tag, across all products. A request in a project counts if the project has a tag. Any other request counts if its chat or session has one. A recent day's count can still grow. Null if tags aren't available to the organization, the date range is over 31 days, rows are grouped, the request filters by `rbac_group_id` or `project_id`, or the counts can't be read.

  - `claude_code_metrics: BetaAnalyticsClaudeCodeMetrics`

    Claude Code activity metrics for a single user on a given day.

    - `core_metrics: BetaAnalyticsCoreCodeMetrics`

      Core Claude Code activity metrics for a single user on a given day.

      - `artifacts_created_count: number`

        Number of artifacts created in Claude Code sessions: an artifact counts once, on the day a session first saves it. Counted from 2026-08-17; 0 on earlier days. Exact in date-range mode: a creation belongs to exactly one day, so the per-day counts never overlap and their sum over the window is the exact count of distinct creations in it.

      - `commit_count: number`

        Number of commits made via Claude Code.

      - `distinct_session_count: number or null`

        Number of distinct Claude Code sessions. On aggregated rows and in date-range mode, this is the sum of the per-day distinct counts. A session almost never crosses a UTC day boundary, so in practice the sum is the true distinct count.

      - `lines_of_code: BetaAnalyticsLinesOfCode`

        Lines of code added and removed via Claude Code.

        - `added_count: number`

          Lines of code added.

        - `removed_count: number`

          Lines of code removed.

      - `pull_request_count: number`

        Number of pull requests created via Claude Code.

    - `tool_actions: BetaAnalyticsToolActions`

      Per-tool accepted/rejected counts for Claude Code file modification tools.

      - `edit_tool: BetaAnalyticsToolActionCounts`

        Accepted/rejected counts for a single Claude Code tool type.

        - `accepted_count: number`

          Number of tool proposals accepted.

        - `rejected_count: number`

          Number of tool proposals rejected.

      - `multi_edit_tool: BetaAnalyticsToolActionCounts`

        Accepted/rejected counts for a single Claude Code tool type.

      - `notebook_edit_tool: BetaAnalyticsToolActionCounts`

        Accepted/rejected counts for a single Claude Code tool type.

      - `write_tool: BetaAnalyticsToolActionCounts`

        Accepted/rejected counts for a single Claude Code tool type.

  - `connector_file_download_count: number or null`

    Number of completed connector file downloads by the user, into any product. File content that a connector takes or returns inside a tool call does not count, which excludes the Google Drive, Gmail, and Microsoft 365 connectors. A transfer on a day when the user had no other activity is not reported. Null when the organization has a customer-managed encryption key, the row is filtered by project, no covered day was measured, or the value cannot be read for the request. Counted from 2026-12-14; a date range that starts earlier covers only the days from that date on.

  - `connector_file_upload_count: number or null`

    Number of completed connector file uploads by the user, from any product. File content that a connector takes or returns inside a tool call does not count, which excludes the Google Drive, Gmail, and Microsoft 365 connectors. A transfer on a day when the user had no other activity is not reported. Null when the organization has a customer-managed encryption key, the row is filtered by project, no covered day was measured, or the value cannot be read for the request. Counted from 2026-12-14; a date range that starts earlier covers only the days from that date on.

  - `cowork_metrics: BetaAnalyticsCoworkMetrics`

    Cowork activity metrics for a single user on a given day.

    - `action_count: number`

      Number of tool actions completed in Cowork sessions.

    - `artifacts_created_count: number`

      Number of artifacts created in Cowork sessions: an artifact counts once, on the day a session first saves it. Counted from 2026-08-17; 0 on earlier days. Exact in date-range mode: a creation belongs to exactly one day, so the per-day counts never overlap and their sum over the window is the exact count of distinct creations in it.

    - `connectors_used_count: number`

      Total number of connector invocations in Cowork sessions.

    - `dispatch_turn_count: number`

      Number of Dispatch (background agent) turns completed.

    - `distinct_connectors_used_count: number or null`

      Number of distinct connectors used in Cowork sessions. Approximate (typical error <2%) in date-range mode. Null on aggregated rows where a distinct count cannot be computed.

    - `distinct_plugins_used_count: number or null`

      Number of distinct plugins used in Cowork sessions. Null while Cowork plugin-use metrics are not enabled for this organization. Approximate (typical error <2%) in date-range mode. Null on aggregated rows where a distinct count cannot be computed.

    - `distinct_session_count: number or null`

      Number of distinct Cowork sessions. Approximate (typical error <2%) in date-range mode. Null on aggregated rows where a distinct count cannot be computed.

    - `distinct_skills_used_count: number or null`

      Number of distinct skills used in Cowork sessions. Approximate (typical error <2%) in date-range mode. Null on aggregated rows where a distinct count cannot be computed.

    - `edit_tool_count: number or null`

      Number of successful Edit tool calls in Cowork sessions. Null while the file-edit metrics are not enabled for this organization.

    - `file_edit_count: number or null`

      Number of successful file-edit tool calls (Edit, MultiEdit, Write, NotebookEdit) in Cowork sessions. Null, never 0, while the file-edit metrics are not enabled for this organization.

    - `message_count: number`

      Number of messages sent in Cowork sessions.

    - `multi_edit_tool_count: number or null`

      Number of successful MultiEdit tool calls in Cowork sessions. Null while the file-edit metrics are not enabled for this organization.

    - `notebook_edit_tool_count: number or null`

      Number of successful NotebookEdit tool calls in Cowork sessions. Null while the file-edit metrics are not enabled for this organization.

    - `plugins_used_count: number or null`

      Total number of plugin invocations in Cowork sessions. Null while Cowork plugin-use metrics are not enabled for this organization.

    - `sessions_with_file_edits_count: number or null`

      Number of distinct Cowork sessions with at least one successful file-edit tool call. Null while the file-edit metrics are not enabled for this organization. Approximate (typical error <2%) in date-range mode. Null on aggregated rows where a distinct count cannot be computed.

    - `skills_used_count: number`

      Total number of skill invocations in Cowork sessions.

    - `write_tool_count: number or null`

      Number of successful Write tool calls in Cowork sessions. Null while the file-edit metrics are not enabled for this organization.

  - `design_metrics: BetaAnalyticsDesignMetrics`

    Claude Design activity metrics for a single user on a given day.

    - `distinct_projects_created_count: number`

      Number of distinct Claude Design projects created. Exact in date-range mode: a creation belongs to exactly one day, so the per-day counts never overlap and their sum over the window is the exact count of distinct creations in it.

    - `distinct_projects_used_count: number or null`

      Number of distinct Claude Design projects the user worked in. Approximate (typical error <2%) in date-range mode. Null on aggregated rows where a distinct count cannot be computed.

    - `distinct_session_count: number or null`

      Number of distinct Claude Design sessions. Approximate (typical error <2%) in date-range mode. Null on aggregated rows where a distinct count cannot be computed.

    - `message_count: number`

      Number of messages sent in Claude Design sessions.

  - `distinct_user_count: number or null`

    Number of distinct active users represented by this row. Only set for grouped rollups (`group_by[]`); null for per-user rows. In date-range mode, recomputed as an exact distinct count of the group's active members over the requested window, never a sum of per-day values.

  - `office_metrics: BetaAnalyticsOfficeMetrics`

    Office Agent activity metrics for a single user on a given day, broken out by Office product.

    - `excel: BetaAnalyticsOfficeProductMetrics`

      Office Agent activity metrics for a single user on a given day within one Office product.

      - `connectors_used_count: number`

        Number of MCP connector invocations.

      - `distinct_connectors_used_count: number or null`

        Number of distinct MCP connectors used. Approximate (typical error <2%) in date-range mode. Null on aggregated rows where a distinct count cannot be computed.

      - `distinct_session_count: number or null`

        Number of distinct Office Agent sessions. Approximate (typical error <2%) in date-range mode. Null on aggregated rows where a distinct count cannot be computed.

      - `distinct_skills_used_count: number or null`

        Number of distinct skills used. Approximate (typical error <2%) in date-range mode. Null on aggregated rows where a distinct count cannot be computed.

      - `message_count: number`

        Number of messages sent.

      - `skills_used_count: number`

        Number of skill invocations.

    - `outlook: BetaAnalyticsOfficeProductMetrics`

      Office Agent activity metrics for a single user on a given day within one Office product.

    - `powerpoint: BetaAnalyticsOfficeProductMetrics`

      Office Agent activity metrics for a single user on a given day within one Office product.

    - `word: BetaAnalyticsOfficeProductMetrics`

      Office Agent activity metrics for a single user on a given day within one Office product.

  - `science_metrics: BetaAnalyticsScienceMetrics`

    Claude Science activity metrics for a single user on a given day.

    - `delegation_count: number`

      Number of delegations (handoffs to a specialized agent) in Claude Science sessions.

    - `distinct_session_count: number or null`

      Number of distinct Claude Science sessions. Approximate (typical error <2%) in date-range mode. Null on aggregated rows where a distinct count cannot be computed.

    - `message_count: number`

      Number of messages sent in Claude Science sessions.

    - `remote_compute_job_count: number`

      Number of remote compute jobs launched from Claude Science sessions.

    - `skills_used_count: number`

      Total number of skill invocations in Claude Science sessions.

  - `user: BetaAnalyticsUser or null`

    The user this row describes. Null on rows aggregated across users.

    - `type: "user"`

      Object type. Always `user`.

      default: user

    - `id: string`

      Tagged user identifier (e.g. `user_...`).

    - `email_address: string`

      Email address of the user.

  - `web_search_count: number`

    Number of web searches performed.

  - `chat_cowork_unified_metrics: optional BetaAnalyticsChatCoworkUnifiedMetrics or null`

    Activity recorded while the member had Chat and Cowork unified (Cowork's features inside claude.ai chat) turned on, split into `chat` (chat activity) and `sessions` (Cowork activity). Omitted from the response where Chat and Cowork unified is not available.

    - `chat: BetaAnalyticsChatCoworkUnifiedChatMetrics`

      Chat activity recorded while members had Chat and Cowork unified turned
      on.

      - `connectors_used_count: number`

        Same measure as `chat_metrics.connectors_used_count`, for activity recorded while members had Chat and Cowork unified turned on.

      - `distinct_artifacts_created_count: number`

        Same measure as `chat_metrics.distinct_artifacts_created_count`, for activity recorded while members had Chat and Cowork unified turned on. Exact in date-range mode: a creation belongs to exactly one day, so the per-day counts never overlap and their sum over the window is the exact count of distinct creations in it.

      - `distinct_connectors_used_count: number or null`

        Same measure as `chat_metrics.distinct_connectors_used_count`, for activity recorded while members had Chat and Cowork unified turned on. Approximate (typical error <2%) in date-range mode. Null on aggregated rows where a distinct count cannot be computed.

      - `distinct_conversation_count: number or null`

        Number of distinct chat conversations the user participated in while they had Chat and Cowork unified turned on. A chat can be excluded for a day on which all of its messages count in `sessions.message_count`. Approximate (typical error <2%) in date-range mode. Null on aggregated rows where a distinct count cannot be computed.

      - `distinct_files_uploaded_count: number or null`

        Number of distinct files linked to the user while they had Chat and Cowork unified turned on, such as files the user uploads and images that Claude's tools return while Claude works. Unlike `chat_metrics.distinct_files_uploaded_count`, this count often includes files Claude delivers to the user in Chat. Long text pasted into Chat usually counts as one file. Approximate (typical error <2%) in date-range mode. Null on aggregated rows where a distinct count cannot be computed.

      - `distinct_projects_created_count: number`

        Same measure as `chat_metrics.distinct_projects_created_count`, for activity recorded while members had Chat and Cowork unified turned on. Exact in date-range mode: a creation belongs to exactly one day, so the per-day counts never overlap and their sum over the window is the exact count of distinct creations in it.

      - `distinct_projects_used_count: number or null`

        Same measure as `chat_metrics.distinct_projects_used_count`, for activity recorded while members had Chat and Cowork unified turned on. Approximate (typical error <2%) in date-range mode. Null on aggregated rows where a distinct count cannot be computed.

      - `distinct_shared_artifacts_viewed_count: number or null`

        Always null: shared-artifact views are not currently measured.

      - `distinct_skills_used_count: number or null`

        Same measure as `chat_metrics.distinct_skills_used_count`, for activity recorded while members had Chat and Cowork unified turned on. Approximate (typical error <2%) in date-range mode. Null on aggregated rows where a distinct count cannot be computed.

      - `message_count: number`

        Number of chat messages sent while members had Chat and Cowork unified
        turned on. A chat can start counting as a Cowork session, for example when
        Claude runs code or edits a file in it. Later messages in that chat can then
        count in `sessions.message_count` instead of here, so do not compare this
        count directly with `chat_metrics.message_count`.

      - `shared_conversations_viewed_count: number`

        Same measure as `chat_metrics.shared_conversations_viewed_count`, for activity recorded while members had Chat and Cowork unified turned on.

      - `thinking_message_count: number`

        Number of chat messages that used extended thinking while members had
        Chat and Cowork unified turned on. Excludes messages that count in
        `sessions.message_count`; `sessions` has no equivalent thinking count.

    - `sessions: BetaAnalyticsChatCoworkUnifiedSessionsMetrics`

      Cowork session activity recorded while members had Chat and Cowork
      unified turned on.

      - `action_count: number`

        Same measure as `cowork_metrics.action_count`, for activity recorded while members had Chat and Cowork unified turned on.

      - `artifacts_created_count: number`

        Same measure as `cowork_metrics.artifacts_created_count`, for activity recorded while members had Chat and Cowork unified turned on. Exact in date-range mode: a creation belongs to exactly one day, so the per-day counts never overlap and their sum over the window is the exact count of distinct creations in it.

      - `connectors_used_count: number`

        Same measure as `cowork_metrics.connectors_used_count`, for activity recorded while members had Chat and Cowork unified turned on.

      - `dispatch_turn_count: number`

        Same measure as `cowork_metrics.dispatch_turn_count`, for activity recorded while members had Chat and Cowork unified turned on.

      - `distinct_connectors_used_count: number or null`

        Same measure as `cowork_metrics.distinct_connectors_used_count`, for activity recorded while members had Chat and Cowork unified turned on. Approximate (typical error <2%) in date-range mode. Null on aggregated rows where a distinct count cannot be computed.

      - `distinct_plugins_used_count: number or null`

        Same measure as `cowork_metrics.distinct_plugins_used_count`, for activity recorded while members had Chat and Cowork unified turned on. Approximate (typical error <2%) in date-range mode. Null on aggregated rows where a distinct count cannot be computed.

      - `distinct_session_count: number or null`

        Same measure as `cowork_metrics.distinct_session_count`, for activity recorded while members had Chat and Cowork unified turned on. Approximate (typical error <2%) in date-range mode. Null on aggregated rows where a distinct count cannot be computed.

      - `distinct_skills_used_count: number or null`

        Same measure as `cowork_metrics.distinct_skills_used_count`, for activity recorded while members had Chat and Cowork unified turned on. Approximate (typical error <2%) in date-range mode. Null on aggregated rows where a distinct count cannot be computed.

      - `edit_tool_count: number or null`

        Same measure as `cowork_metrics.edit_tool_count`, for activity recorded while members had Chat and Cowork unified turned on.

      - `file_edit_count: number or null`

        Same measure as `cowork_metrics.file_edit_count`, for activity recorded while members had Chat and Cowork unified turned on.

      - `message_count: number`

        Same measure as `cowork_metrics.message_count`, for activity recorded while members had Chat and Cowork unified turned on.

      - `multi_edit_tool_count: number or null`

        Same measure as `cowork_metrics.multi_edit_tool_count`, for activity recorded while members had Chat and Cowork unified turned on. Claude no longer has a multi-edit tool, so expect 0 when not null; each edit is now a separate Edit tool call, counted in `edit_tool_count` and `file_edit_count`.

      - `notebook_edit_tool_count: number or null`

        Same measure as `cowork_metrics.notebook_edit_tool_count`, for activity recorded while members had Chat and Cowork unified turned on.

      - `plugins_used_count: number or null`

        Same measure as `cowork_metrics.plugins_used_count`, for activity recorded while members had Chat and Cowork unified turned on.

      - `sessions_with_file_edits_count: number or null`

        Same measure as `cowork_metrics.sessions_with_file_edits_count`, for activity recorded while members had Chat and Cowork unified turned on. Approximate (typical error <2%) in date-range mode. Null on aggregated rows where a distinct count cannot be computed.

      - `skills_used_count: number`

        Same measure as `cowork_metrics.skills_used_count`, for activity recorded while members had Chat and Cowork unified turned on.

      - `write_tool_count: number or null`

        Same measure as `cowork_metrics.write_tool_count`, for activity recorded while members had Chat and Cowork unified turned on.

  - `claude_tag_metrics: optional BetaAnalyticsClaudeTagMetrics or null`

    Claude Tag activity in Slack by a user who has linked a Claude account. Activity by Slack users who have not linked an account appears only in the `/summaries` Claude Tag counts, so these rows do not add up to those counts. Omitted from the response on deployments that do not offer Claude Tag reporting.

    - `active_day_count: number or null`

      1 on a day the user was active in Claude Tag in Slack, otherwise 0. In date-range mode it is summed over the window, giving the number of active days; on grouped rows it is the total of all members' active days. Null when Claude Tag data cannot be read for the request. Otherwise, 0 on a row filtered by project, and null on any other row when no covered day was measured.

    - `active_message_count: number or null`

      Number of the user's Slack messages that count as Claude Tag activity: @-mentions, direct messages, requests in group direct messages, and thread posts Claude answered. Other messages are not counted. Null when Claude Tag data cannot be read for the request. Otherwise, 0 on a row filtered by project, and null on any other row when no covered day was measured.

  - `last_activity_date: optional string or null`

    Most recent UTC day (YYYY-MM-DD) within the requested window on which the user had any counted activity. In single-day mode it equals the requested `date`. In date-range rollup mode it is the latest active day from `starting_date` (inclusive) to `ending_date` (exclusive), and never a day earlier than the window start.

    On filtered requests (`filter[]`), only days matching the filter count: with `filter[]=rbac_group_id:{id}` it is the last day the user was active while a member of that group, consistent with the row's other metrics. On grouped (`group_by[]`) rows it is the latest day any member of the group was active (the requested `date` in single-day mode). Omitted from the response while last-activity reporting is not enabled for this organization.

    format: date

  - `rbac_group_id: optional string or null`

    Tagged RBAC group identifier (`rbac_group_...`), matching the spend-limits API spelling. Present only when the request groups by `rbac_group_id`.

  - `rbac_group_name: optional string or null`

    Resolved RBAC group display name, returned alongside `rbac_group_id` when name resolution is available. Null if the group has been deleted or its name could not be resolved; `rbac_group_id` remains the stable key.

- `next_page: string or null`

  Opaque cursor for the next page, or null if there are no more results.
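
Several counters above, such as `file_edit_count`, use null to mean "not measured" rather than zero. A minimal sketch of one way a client might total such a counter across rows without hiding that gap follows. The helper `sum_or_null` and the sample values are hypothetical, and propagating null is a client-side choice, not API behavior.

```bash
# Hypothetical helper: reads one value per line (a number or the word null).
# Prints the sum, or null if any input was null (assumed policy: unknown stays unknown).
sum_or_null() {
  awk '$1 == "null" { missing = 1; next }
       { total += $1 }
       END { print (missing ? "null" : total + 0) }'
}

printf '%s\n' 3 0 5 | sum_or_null      # prints 8
printf '%s\n' 3 null 5 | sum_or_null   # prints null
```

Summing suits additive counters only; counts described as approximate in date-range mode can overlap across days.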

#### Example

```bash
curl https://api.anthropic.com/v1/organizations/analytics/users \
    -H 'anthropic-version: 2026-10-21' \
    -H "Authorization: Bearer $ANTHROPIC_API_KEY"
```
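
A sketch of a date-range rollup grouped by RBAC group, the mode in which `distinct_user_count` and `rbac_group_id` are set. The parameter names come from the field descriptions above; the wrapper `users_by_group` and the dates in the usage line are hypothetical.

```bash
# Hypothetical wrapper: $1 = starting_date (inclusive), $2 = ending_date (exclusive).
# -G sends the data as a query string; -g disables URL globbing of [ and ].
users_by_group() {
  curl -sS -g -G https://api.anthropic.com/v1/organizations/analytics/users \
      -H 'anthropic-version: 2026-10-21' \
      -H "Authorization: Bearer $ANTHROPIC_API_KEY" \
      --data-urlencode "starting_date=$1" \
      --data-urlencode "ending_date=$2" \
      --data-urlencode 'group_by[]=rbac_group_id'
}

# Usage (hypothetical dates, covers all of March): users_by_group 2026-03-01 2026-04-01
```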

##### Response (200)

```json
{
  "data": [
    {
      "chat_metrics": {
        "connectors_used_count": 0,
        "distinct_artifacts_created_count": 0,
        "distinct_connectors_used_count": 0,
        "distinct_conversation_count": 0,
        "distinct_files_uploaded_count": 0,
        "distinct_projects_created_count": 0,
        "distinct_projects_used_count": 0,
        "distinct_shared_artifacts_viewed_count": 0,
        "distinct_skills_used_count": 0,
        "message_count": 0,
        "shared_conversations_viewed_count": 0,
        "thinking_message_count": 0
      },
      "claude_apps_tagged_request_count": 0,
      "claude_code_metrics": {
        "core_metrics": {
          "artifacts_created_count": 0,
          "commit_count": 0,
          "distinct_session_count": 0,
          "lines_of_code": {
            "added_count": 0,
            "removed_count": 0
          },
          "pull_request_count": 0
        },
        "tool_actions": {
          "edit_tool": {
            "accepted_count": 0,
            "rejected_count": 0
          },
          "multi_edit_tool": {
            "accepted_count": 0,
            "rejected_count": 0
          },
          "notebook_edit_tool": {
            "accepted_count": 0,
            "rejected_count": 0
          },
          "write_tool": {
            "accepted_count": 0,
            "rejected_count": 0
          }
        }
      },
      "connector_file_download_count": 0,
      "connector_file_upload_count": 0,
      "cowork_metrics": {
        "action_count": 0,
        "artifacts_created_count": 0,
        "connectors_used_count": 0,
        "dispatch_turn_count": 0,
        "distinct_connectors_used_count": 0,
        "distinct_plugins_used_count": 0,
        "distinct_session_count": 0,
        "distinct_skills_used_count": 0,
        "edit_tool_count": 0,
        "file_edit_count": 0,
        "message_count": 0,
        "multi_edit_tool_count": 0,
        "notebook_edit_tool_count": 0,
        "plugins_used_count": 0,
        "sessions_with_file_edits_count": 0,
        "skills_used_count": 0,
        "write_tool_count": 0
      },
      "design_metrics": {
        "distinct_projects_created_count": 0,
        "distinct_projects_used_count": 0,
        "distinct_session_count": 0,
        "message_count": 0
      },
      "distinct_user_count": 0,
      "office_metrics": {
        "excel": {
          "connectors_used_count": 0,
          "distinct_connectors_used_count": 0,
          "distinct_session_count": 0,
          "distinct_skills_used_count": 0,
          "message_count": 0,
          "skills_used_count": 0
        },
        "outlook": {
          "connectors_used_count": 0,
          "distinct_connectors_used_count": 0,
          "distinct_session_count": 0,
          "distinct_skills_used_count": 0,
          "message_count": 0,
          "skills_used_count": 0
        },
        "powerpoint": {
          "connectors_used_count": 0,
          "distinct_connectors_used_count": 0,
          "distinct_session_count": 0,
          "distinct_skills_used_count": 0,
          "message_count": 0,
          "skills_used_count": 0
        },
        "word": {
          "connectors_used_count": 0,
          "distinct_connectors_used_count": 0,
          "distinct_session_count": 0,
          "distinct_skills_used_count": 0,
          "message_count": 0,
          "skills_used_count": 0
        }
      },
      "science_metrics": {
        "delegation_count": 0,
        "distinct_session_count": 0,
        "message_count": 0,
        "remote_compute_job_count": 0,
        "skills_used_count": 0
      },
      "user": {
        "id": "id",
        "email_address": "email_address",
        "type": "user"
      },
      "web_search_count": 0,
      "chat_cowork_unified_metrics": {
        "chat": {
          "connectors_used_count": 0,
          "distinct_artifacts_created_count": 0,
          "distinct_connectors_used_count": 0,
          "distinct_conversation_count": 0,
          "distinct_files_uploaded_count": 0,
          "distinct_projects_created_count": 0,
          "distinct_projects_used_count": 0,
          "distinct_shared_artifacts_viewed_count": 0,
          "distinct_skills_used_count": 0,
          "message_count": 0,
          "shared_conversations_viewed_count": 0,
          "thinking_message_count": 0
        },
        "sessions": {
          "action_count": 0,
          "artifacts_created_count": 0,
          "connectors_used_count": 0,
          "dispatch_turn_count": 0,
          "distinct_connectors_used_count": 0,
          "distinct_plugins_used_count": 0,
          "distinct_session_count": 0,
          "distinct_skills_used_count": 0,
          "edit_tool_count": 0,
          "file_edit_count": 0,
          "message_count": 0,
          "multi_edit_tool_count": 0,
          "notebook_edit_tool_count": 0,
          "plugins_used_count": 0,
          "sessions_with_file_edits_count": 0,
          "skills_used_count": 0,
          "write_tool_count": 0
        }
      },
      "claude_tag_metrics": {
        "active_day_count": 0,
        "active_message_count": 0
      },
      "last_activity_date": "2019-12-27",
      "rbac_group_id": "rbac_group_id",
      "rbac_group_name": "rbac_group_name"
    }
  ],
  "next_page": "next_page"
}
```

## Organization › Analytics › Apps › Chat › Projects

### Get Chat Project Usage

**GET** `/v1/organizations/analytics/apps/chat/projects`

Get per-project activity for a given day or date range, with cursor-based pagination.

Returns activity metrics for each project in the organization, sorted by
project ID. Use `group_by[]` to break projects out per member or per RBAC
group, and `filter[]` to scope results; the parameter descriptions list the
supported dimensions. Available to organizations on a Claude Enterprise
plan. Requires an API key with the `read:analytics` scope.
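
A minimal sketch of breaking one day's projects out per member or per RBAC group. The wrapper `chat_projects_grouped` is hypothetical, and its local check on the dimension is an added convenience that mirrors the two dimensions this endpoint supports.

```bash
# Hypothetical wrapper: $1 = date (YYYY-MM-DD), $2 = group_by dimension.
chat_projects_grouped() {
  # Reject unsupported dimensions locally instead of waiting for a 400.
  case "$2" in
    user_id | rbac_group_id) ;;
    *) echo "unsupported group_by dimension: $2" >&2; return 1 ;;
  esac
  curl -sS -g -G https://api.anthropic.com/v1/organizations/analytics/apps/chat/projects \
      -H 'anthropic-version: 2026-10-21' \
      -H "Authorization: Bearer $ANTHROPIC_API_KEY" \
      --data-urlencode "date=$1" \
      --data-urlencode "group_by[]=$2"
}

# Usage (hypothetical date): chat_projects_grouped 2026-03-02 user_id
```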

#### Query parameters

- `date: optional string`

  UTC date in YYYY-MM-DD format. The day to get project activity for. Data is typically available with a 1-day lag (varies by query; the error for a too-recent date names the latest available day) and may be revised by a few percent over the following days. No earlier than 2026-01-01.

  format: date

- `ending_date: optional string`

  UTC date in YYYY-MM-DD format. End of the date range (exclusive); only valid with `starting_date`. Data is typically available with a 1-day lag (varies by query; the error for a too-recent date names the latest available day), so this can be at most today. Defaults to today when omitted; the default is resolved once, when the first page is served, and reused for the rest of the pagination sequence. At most 366 days after `starting_date`.

  format: date

- `"filter[]": optional array of string`

  Filters as `dimension:value`, e.g. `filter[]=rbac_group_id:{id}`. Repeat the parameter to combine filters: values within one dimension are ORed, and different dimensions are ANDed. Supported dimensions on this endpoint: `project_id`, `rbac_group_id`, `user_id`. An unsupported dimension returns 400. At most 100 entries.

  Value forms: `project_id` takes a tagged project ID (`claude_proj_...`). `rbac_group_id` takes the tagged ID (`rbac_group_...`, as emitted in responses and by the spend-limits API) or a bare group UUID, and matches users who held the group at any point during each covered UTC day (time-of-usage attribution). `user_id` takes a tagged user ID (`user_...`), as emitted in responses.

  maxItems: 100

- `"group_by[]": optional array of BetaAnalyticsProjectGroupBy`

  Dimensions to break results out by (e.g. `group_by[]=user_id`). Supported on this endpoint: `rbac_group_id`, `user_id`. Grouped rows carry the requested dimension values as additional fields and paginate like ungrouped responses via `next_page`; an unsupported dimension returns 400. `rbac_group_id` attributes a user to every group they held at any point during each covered UTC day, so grouped rows are not an exclusive partition and can sum above org-level totals. At most 100 entries.

  maxItems: 100

  - `"rbac_group_id"`

  - `"user_id"`

- `limit: optional number`

  Number of results per page (1-1000, default 100).

  minimum: 1, maximum: 1000

- `order: optional BetaAnalyticsOrder`

  Sort direction: `asc` or `desc`. Applies to `order_by`, or to the endpoint's default sort field when `order_by` is omitted. Defaults to `asc` for the endpoint's default sort field and to `desc` when `order_by` names a metric (a top-N ranking).

  - `"asc"`

  - `"desc"`

- `order_by: optional string`

  Sort field. Supported on this endpoint: `project_id` (the default). An unsupported value returns 400. Sending `order_by`, or `order` without `order_by`, returns 400 if the request also has `group_by[]` or a filter on `rbac_group_id` or `user_id`.

- `page: optional string`

  Opaque cursor from a previous response's `next_page` field.

- `starting_date: optional string`

  UTC date in YYYY-MM-DD format. Start of a date range (inclusive). Use either `date` or `starting_date`, not both.

  Enables rollup mode: one row per entity, aggregated over the whole range. Addable counters are summed across days. A distinct count is never summed where summing could double-count; its range value is instead recomputed exactly over the window, approximated (typical error under 2%), or null. Creation-event counts are summed, because their per-day values cannot overlap and the sum is therefore exact. Each field's own description says which applies.

  Data is typically available with a 1-day lag (varies by query; the error for a too-recent date names the latest available day) and may be revised by a few percent over the following days. No earlier than 2026-01-01.

  format: date
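
To show why rollup mode does not sum distinct counts, the sketch below uses hypothetical activity rows in which one user is active on two days. It runs locally and only illustrates the arithmetic; it does not reflect how the API computes the values.

```bash
# Hypothetical "day user" activity rows; user_b is active on both days.
rows='2026-03-01 user_a
2026-03-01 user_b
2026-03-02 user_b
2026-03-02 user_c'

# Sum of per-day distinct users = number of unique (day, user) pairs.
per_day_sum=$(printf '%s\n' "$rows" | sort -u | awk 'END { print NR }')

# Distinct users over the whole window = number of unique users.
window_distinct=$(printf '%s\n' "$rows" | awk '{ print $2 }' | sort -u | awk 'END { print NR }')

echo "per-day sum: $per_day_sum"           # per-day sum: 4
echo "window distinct: $window_distinct"   # window distinct: 3
```

Adding single-day responses would count `user_b` twice, so a range total is better requested with `starting_date`.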

#### Headers

- `"anthropic-version": optional string`

  The version of the Claude API you want to use.

  Read more about versioning and our version history [here](https://platform.claude.com/docs/en/api/versioning?sdk=http).

#### Returns

- `data: array of BetaAnalyticsProjectActivity`

  - `created_at: string or null`

    Project creation timestamp in RFC 3339 format. Null if the project was deleted before attribution was recorded.

    format: date-time

  - `created_by: BetaAnalyticsUser or null`

    User who created the project. Null if the project was deleted before attribution was recorded, or if the creator's account no longer exists.

    - `type: "user"`

      Object type. Always `user`.

      default: user

    - `id: string`

      Tagged user identifier (e.g. `user_...`).

    - `email_address: string`

      Email address of the user.

  - `distinct_conversation_count: number or null`

    Number of distinct conversations in the project. Null on aggregated rows where a distinct count cannot be computed.

  - `distinct_user_count: number`

    Number of distinct users who used the project on the requested day or, in date-range mode, over the requested window. In date-range mode it is recomputed as an exact distinct count over the window, never a sum of per-day values.

  - `message_count: number`

    Number of messages sent in the project on the requested day or, in date-range mode, over the requested window.

  - `project_id: string`

    Tagged project identifier (e.g. `claude_proj_...`).

  - `project_name: string`

    Name of the project.

  - `rbac_group_id: optional string or null`

    Tagged RBAC group identifier (`rbac_group_...`), matching the spend-limits API spelling. Present only when the request groups by `rbac_group_id`.

  - `rbac_group_name: optional string or null`

    Resolved RBAC group display name, returned alongside `rbac_group_id` when name resolution is available. Null if the group has been deleted or its name could not be resolved; `rbac_group_id` remains the stable key.

  - `user_id: optional string or null`

    Tagged user identifier (e.g. `user_...`). Present only when the request groups by `user_id`.

- `next_page: string or null`

  Opaque cursor for the next page, or null if there are no more results.
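
A minimal pagination sketch: pass each response's `next_page` back as `page` until it is null. The function `fetch_all_chat_projects` is hypothetical, resending the other parameters on every page is an assumption, and the `sed` extraction is a dependency-free stand-in for a real JSON parser.

```bash
# Hypothetical helper: prints every response page for the day given in $1.
fetch_all_chat_projects() {
  local day="$1" cursor="" body
  while :; do
    # Assumption: date and limit are resent with each page; page is added only once a cursor exists.
    body=$(curl -fsS -G https://api.anthropic.com/v1/organizations/analytics/apps/chat/projects \
        -H 'anthropic-version: 2026-10-21' \
        -H "Authorization: Bearer $ANTHROPIC_API_KEY" \
        --data-urlencode "date=$day" \
        --data-urlencode 'limit=1000' \
        ${cursor:+--data-urlencode "page=$cursor"}) || return 1
    printf '%s\n' "$body"
    # A quoted next_page yields the cursor; null yields an empty string.
    cursor=$(printf '%s\n' "$body" | sed -n 's/.*"next_page": *"\([^"]*\)".*/\1/p')
    [ -n "$cursor" ] || break
  done
}

# Usage (hypothetical date): fetch_all_chat_projects 2026-03-02
```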

#### Example

```bash
curl https://api.anthropic.com/v1/organizations/analytics/apps/chat/projects \
    -H 'anthropic-version: 2026-10-21' \
    -H "Authorization: Bearer $ANTHROPIC_API_KEY"
```
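
A sketch of combining filters: two `user_id` values (OR) together with one `rbac_group_id` value (AND). The wrapper `chat_projects_filtered` and its arguments are hypothetical.

```bash
# Hypothetical wrapper: $1 = date, $2 and $3 = tagged user IDs, $4 = group ID.
# Selects (user $2 OR user $3) AND group $4.
# order and order_by are left out because they return 400 with these filters.
chat_projects_filtered() {
  curl -sS -g -G https://api.anthropic.com/v1/organizations/analytics/apps/chat/projects \
      -H 'anthropic-version: 2026-10-21' \
      -H "Authorization: Bearer $ANTHROPIC_API_KEY" \
      --data-urlencode "date=$1" \
      --data-urlencode "filter[]=user_id:$2" \
      --data-urlencode "filter[]=user_id:$3" \
      --data-urlencode "filter[]=rbac_group_id:$4"
}

# Usage (hypothetical values): chat_projects_filtered 2026-03-02 "$USER_A" "$USER_B" "$GROUP_ID"
```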

##### Response (200)

```json
{
  "data": [
    {
      "created_at": "2019-12-27T18:11:19.117Z",
      "created_by": {
        "id": "id",
        "email_address": "email_address",
        "type": "user"
      },
      "distinct_conversation_count": 0,
      "distinct_user_count": 0,
      "message_count": 0,
      "project_id": "project_id",
      "project_name": "project_name",
      "rbac_group_id": "rbac_group_id",
      "rbac_group_name": "rbac_group_name",
      "user_id": "user_id"
    }
  ],
  "next_page": "next_page"
}
```

## Organization › Analytics › Projects

### Get Project Usage

**GET** `/v1/organizations/analytics/projects`

Get per-project activity for a given day or date range, with cursor-based pagination.

Returns activity metrics for each project in the new projects experience,
sorted by project ID. Classic projects are reported by
`/v1/organizations/analytics/apps/chat/projects` instead. Use `group_by[]` to break projects out per
member or per RBAC group, and `filter[]` to scope results; the parameter
descriptions list the supported dimensions. Available to organizations on
a Claude Enterprise plan. Requires an API key with the `read:analytics`
scope.
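
Because new and classic projects are reported by different endpoints, a client holding a project ID has to pick one. A minimal sketch, assuming the ID prefixes shown in each endpoint's `filter[]` description (`chan_...` here, `claude_proj_...` for classic projects) are a reliable signal; `project_endpoint` and the sample IDs are hypothetical.

```bash
# Hypothetical helper: maps a tagged project ID to an analytics path.
# Assumption: the ID prefix identifies the project type.
project_endpoint() {
  case "$1" in
    chan_*) echo /v1/organizations/analytics/projects ;;
    claude_proj_*) echo /v1/organizations/analytics/apps/chat/projects ;;
    *) echo "unrecognized project ID: $1" >&2; return 1 ;;
  esac
}

project_endpoint chan_example          # /v1/organizations/analytics/projects
project_endpoint claude_proj_example   # /v1/organizations/analytics/apps/chat/projects
```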

#### Query parameters

- `date: optional string`

  UTC date in YYYY-MM-DD format. The day to get project activity for. Data is typically available with a 1-day lag (varies by query; the error for a too-recent date names the latest available day) and may be revised by a few percent over the following days. No earlier than 2026-01-01.

  format: date

- `ending_date: optional string`

  UTC date in YYYY-MM-DD format. End of the date range (exclusive); only valid with `starting_date`. Data is typically available with a 1-day lag (varies by query; the error for a too-recent date names the latest available day), so this can be at most today. Defaults to today when omitted; the default is resolved once, when the first page is served, and reused for the rest of the pagination sequence. At most 366 days after `starting_date`.

  format: date

- `"filter[]": optional array of string`

  Filters as `dimension:value`, e.g. `filter[]=rbac_group_id:{id}`. Repeat the parameter to combine filters: values within one dimension are ORed, and different dimensions are ANDed. Supported dimensions on this endpoint: `project_id`, `rbac_group_id`, `user_id`. An unsupported dimension returns 400. At most 100 entries.

  Value forms: `project_id` takes a tagged project ID (`chan_...`). `rbac_group_id` takes the tagged ID (`rbac_group_...`, as emitted in responses and by the spend-limits API) or a bare group UUID, and matches users who held the group at any point during each covered UTC day (time-of-usage attribution). `user_id` takes a tagged user ID (`user_...`), as emitted in responses.

  maxItems: 100

- `"group_by[]": optional array of BetaAnalyticsSessionProjectGroupBy`

  Dimensions to break results out by (e.g. `group_by[]=user_id`). Supported on this endpoint: `rbac_group_id`, `user_id`. Grouped rows carry the requested dimension values as additional fields and paginate like ungrouped responses via `next_page`; an unsupported dimension returns 400. `rbac_group_id` attributes a user to every group they held at any point during each covered UTC day, so grouped rows are not an exclusive partition and can sum above org-level totals. At most 100 entries.

  maxItems: 100

  - `"rbac_group_id"`

  - `"user_id"`

- `limit: optional number`

  Number of results per page (1-1000, default 100).

  minimum: 1, maximum: 1000

- `order: optional BetaAnalyticsOrder`

  Sort direction: `asc` or `desc`. Applies to `order_by`, or to the endpoint's default sort field when `order_by` is omitted. Defaults to `asc` for the endpoint's default sort field and to `desc` when `order_by` names a metric (a top-N ranking).

  - `"asc"`

  - `"desc"`

- `order_by: optional string`

  Sort field. Supported on this endpoint: `project_id` (the default), `attributed_list_price`, `estimated_overage_spend`. An unsupported value returns 400. Sending `order_by`, or `order` without `order_by`, returns 400 if the request also has `group_by[]` or a filter on `rbac_group_id` or `user_id`. `attributed_list_price` and `estimated_overage_spend` can be used only with `starting_date`.

- `page: optional string`

  Opaque cursor from a previous response's `next_page` field.

- `starting_date: optional string`

  UTC date in YYYY-MM-DD format. Start of a date range (inclusive). Use either `date` or `starting_date`, not both. No earlier than 2026-01-01.

  Enables rollup mode, which returns one row per entity aggregated over the whole range. Addable counters are summed across days. A distinct count is never summed where summing could double-count. Depending on the field, its range value is recomputed exactly over the window, approximate (typical error under 2%), null, or an exact per-day sum (for the creation-event counts, whose per-day values cannot overlap). Each field's own description says which applies.

  Data is typically available with a 1-day lag (varies by query; the error for a too-recent date names the latest available day) and may be revised by a few percent over the following days.

  format: date
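
As a minimal sketch of how these parameters combine, the request below ranks projects by estimated overage spend in rollup mode. The helper name `top_projects_by_spend` and the date in the usage line are illustrative assumptions; the parameter names and headers come from this page.

```bash
# Hypothetical helper: rank projects by estimated overage spend.
# $1: starting_date (YYYY-MM-DD), $2: number of rows per page
top_projects_by_spend() {
    # -G sends the --data-urlencode pairs as the query string of a GET request.
    # starting_date is required for sorting by estimated_overage_spend.
    # order is omitted, so a metric sort defaults to desc.
    curl -sS -G https://api.anthropic.com/v1/organizations/analytics/projects \
        --data-urlencode "starting_date=$1" \
        --data-urlencode 'order_by=estimated_overage_spend' \
        --data-urlencode "limit=$2" \
        -H 'anthropic-version: 2026-10-21' \
        -H "Authorization: Bearer $ANTHROPIC_API_KEY"
}
```

For example, `top_projects_by_spend 2026-03-01 10` asks for the ten highest-spend projects since that date. The request leaves out `group_by[]` and the user and group filters to stay clear of the 400 conditions listed under `order_by`.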

#### Headers

- `"anthropic-version": optional string`

  The version of the Claude API you want to use.

  Read more about versioning and our version history [here](https://platform.claude.com/docs/en/api/versioning?sdk=http).

#### Returns

- `data: array of BetaAnalyticsSessionProjectActivity`

  - `attributed_list_price: string or null`

    List-price (rate-card) value of the requests that sessions made in this project, as a decimal string in the minor unit of `currency`. The value is undiscounted and does not tie to billed spend. Null under the same conditions as `estimated_overage_spend`.

  - `created_at: string or null`

    Project creation timestamp in RFC 3339 format. Null if no creation was recorded.

    format: date-time

  - `created_by: BetaAnalyticsProjectCreatorActor or null`

    User who created the project. Null if no creation was recorded, or if the creator's account no longer exists.

    - `type: "user_actor"`

      Actor type. Always `user_actor`.

      default: user_actor

    - `email_address: string`

      Email address of the user.

    - `user_id: string`

      Tagged user identifier (e.g. `user_...`).

  - `currency: string or null`

    Currency for this row's monetary fields (`estimated_overage_spend` and `attributed_list_price`), as an uppercase ISO-4217 code. Always "USD" when either amount is populated; null whenever both amounts are null.

  - `distinct_session_count: number or null`

    Number of sessions (the project chat or a thread) that made at least one request to Claude. A failed or cancelled request counts only if its list price is above zero. Null on aggregated rows where a distinct count cannot be computed.

  - `distinct_user_count: number`

    Number of distinct users with activity in the project on the requested day or, in date-range mode, over the requested window. The range value is recomputed as an exact distinct count over the window, never a sum of per-day values. A user has activity if they sent a message, or if a session or routine they started made a request to Claude. A failed or cancelled request counts only if its list price is above zero.

  - `estimated_overage_spend: string or null`

    Estimated overage spend attributed to this project, as a decimal string in the minor unit of `currency` (cents for USD). Each member's daily post-discount, pre-credit metered overage spend on each product these sessions billed under is allocated across that member's projects, in proportion to the list price of the requests their sessions made in each project. Usage outside a project is not represented. This is an estimate, not a billing number. Null when spend reporting is not enabled for this organization or spend data is temporarily unavailable. Date-range rollup mode returns the window's sum.

  - `message_count: number`

    Number of messages users sent in the project on the requested day.

  - `project_id: string`

    Tagged project identifier (e.g. `chan_...`).

  - `project_name: string or null`

    Name a member gave the project. Null when there is no name to show: the project has no name, is private, is deleted, or cannot be resolved.

  - `project_status: BetaAnalyticsSessionProjectStatus or null`

    State of the project now, not on the requested day. `active` or `archived`, or null when the project is deleted or cannot be resolved. More values may be added.

    - `"active"`

    - `"archived"`

  - `product: optional string or null`

    Product the project's usage bills under for its whole life, set when the project is created: `claude_code` or `chat_cowork_unified` (Chat and Cowork unified). Omitted when the product is not known. More values may be added. Not a `group_by[]` or `filter[]` dimension here.

  - `rbac_group_id: optional string or null`

    Tagged RBAC group identifier (`rbac_group_...`), matching the spend-limits API spelling. Present only when the request grouped by `rbac_group_id`.

  - `rbac_group_name: optional string or null`

    Resolved RBAC group display name, alongside `rbac_group_id` when name resolution is available. Null if the group has been deleted or its name could not be resolved; `rbac_group_id` remains the stable key.

  - `user_id: optional string or null`

    Tagged user identifier (e.g. `user_...`). Present only when the request grouped by `user_id`.

- `next_page: string or null`

  Opaque cursor for the next page, or null if there are no more results.
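
The proportional allocation behind `estimated_overage_spend` can be sketched for one member, one day, and one product. This is an illustration of the description above, not the server's implementation: the helper name, project ids, and amounts are made up.

```bash
# Hypothetical helper: split one member's daily overage across their projects.
# $1: overage spend in minor units (cents for USD)
# stdin: one "project_id list_price" pair per line
allocate_overage() {
    awk -v spend="$1" '
        { id[NR] = $1; price[NR] = $2; total += $2 }
        END {
            for (i = 1; i <= NR; i++) {
                share = spend * price[i] / total
                printf "%s %.2f\n", id[i], share
            }
        }'
}

# Made-up values: 1000 cents split in a 3:1 list-price ratio.
printf '%s\n' 'chan_a 300' 'chan_b 100' | allocate_overage 1000
# chan_a 750.00
# chan_b 250.00
```

A project's value would then be the sum of such shares over every member and product that contributed to it.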

#### Example

```bash
curl https://api.anthropic.com/v1/organizations/analytics/projects \
    -H 'anthropic-version: 2026-10-21' \
    -H "Authorization: Bearer $ANTHROPIC_API_KEY"
```

##### Response (200)

```json
{
  "data": [
    {
      "attributed_list_price": "attributed_list_price",
      "created_at": "2019-12-27T18:11:19.117Z",
      "created_by": {
        "email_address": "email_address",
        "type": "user_actor",
        "user_id": "user_id"
      },
      "currency": "currency",
      "distinct_session_count": 0,
      "distinct_user_count": 0,
      "estimated_overage_spend": "estimated_overage_spend",
      "message_count": 0,
      "project_id": "project_id",
      "project_name": "project_name",
      "project_status": "active",
      "product": "product",
      "rbac_group_id": "rbac_group_id",
      "rbac_group_name": "rbac_group_name",
      "user_id": "user_id"
    }
  ],
  "next_page": "next_page"
}
```
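
Because `attributed_list_price` and `estimated_overage_spend` are decimal strings in cents, they need converting before display. One possible approach, assuming the value has already been extracted from the response and that JSON null arrives as the literal text `null`; the helper name `format_usd` is hypothetical.

```bash
# Hypothetical helper: render a minor-unit amount (cents) as dollars.
format_usd() {
    # Null means the amount is unavailable, which is different from zero.
    if [ "$1" = "null" ]; then
        echo 'n/a'
        return 0
    fi
    # Floating-point division is fine for display, not for accounting.
    awk -v cents="$1" 'BEGIN { printf "%.2f USD\n", cents / 100 }'
}

format_usd 12345   # 123.45 USD
format_usd null    # n/a
```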

## Organization › Analytics › Connectors

### Get Connector Usage

**GET** `/v1/organizations/analytics/connectors`

Get per-connector usage for a given day, with cursor-based pagination.

Returns connector usage metrics for the organization, sorted by connector
name. Connector names are normalized across their various sources; for
example, "Atlassian MCP server" and "mcp-atlassian" both appear as
"atlassian". Use `group_by[]` to break usage out per member, per RBAC
group, or per product surface, and `filter[]` to scope results; the
parameter descriptions list the supported dimensions.

Available to organizations on a Claude Enterprise plan. Requires an API
key with the `read:analytics` scope.

#### Query parameters

- `date: optional string`

  UTC date in YYYY-MM-DD format. The day to get connector usage for. Data is typically available with a 1-day lag (varies by query; the error for a too-recent date names the latest available day) and may be revised by a few percent over the following days. No earlier than 2026-01-01.

  format: date

- `ending_date: optional string`

  UTC date in YYYY-MM-DD format. End of the date range (exclusive); only valid with `starting_date`, and at most 366 days after it. Data is typically available with a 1-day lag (varies by query; the error for a too-recent date names the latest available day), so this can be at most today. When omitted, it defaults to today, resolved once when the first page is served and reused for the rest of the pagination sequence.

  format: date

- `"filter[]": optional array of string`

  Filters as `dimension:value`, e.g. `filter[]=rbac_group_id:{id}`. Repeat the parameter to combine filters: values within one dimension are combined with OR, and different dimensions are combined with AND. Supported dimensions on this endpoint: `connector_name`, `product`, `rbac_group_id`, `user_id`. An unsupported dimension returns 400. At most 100 entries.

  Value forms: `connector_name` matches case-insensitively; a display name such as 'GitHub MCP' also matches its normalized stored form ('github'), and for rows whose `connector_name` is an opaque connector id, the connector's display name (`connector_display_name`) also matches. `product` is one of `chat_cowork_unified`, `chat`, `claude_code`, `cowork`, or `office_agent`; `chat_cowork_unified` is accepted only where Chat and Cowork unified is available. `rbac_group_id` takes the tagged id (`rbac_group_...`, as emitted in responses and by the spend-limits API) or a bare group UUID, and matches users who held the group at any point during each covered UTC day (time-of-usage attribution). `user_id` takes a tagged user id (`user_...`), as emitted in responses.

  maxItems: 100

- `"group_by[]": optional array of BetaAnalyticsConnectorGroupBy`

  Dimensions to break results out by (e.g. `group_by[]=user_id`). Supported on this endpoint: `product`, `rbac_group_id`, `user_id`. Grouped rows carry the requested dimension values as additional fields and paginate like ungrouped responses via `next_page`; an unsupported dimension returns 400. `rbac_group_id` attributes a user to every group they held at any point during each covered UTC day, so grouped rows are not an exclusive partition and can sum above org-level totals. At most 100 entries.

  maxItems: 100

  - `"product"`

  - `"rbac_group_id"`

  - `"user_id"`

- `limit: optional number`

  Number of results per page (1-1000, default 100).

  minimum: 1, maximum: 1000

- `order: optional BetaAnalyticsOrder`

  Sort direction: `asc` or `desc`. Applies to `order_by`, or to the endpoint's default sort field when `order_by` is omitted. Defaults to `asc` for the endpoint's sort column and to `desc` when `order_by` names a metric (a top-N ranking).

  - `"asc"`

  - `"desc"`

- `order_by: optional string`

  Sort field. Supported on this endpoint: `connector_name`, `distinct_user_count`, `read_call_count`, `unclassified_call_count`, `write_call_count`. An unsupported value returns 400. The default is `connector_name`. Sending it, or `order` without `order_by`, returns 400 if the request also has `group_by[]` or a filter on `product`, `rbac_group_id`, or `user_id`. `read_call_count`, `write_call_count`, and `unclassified_call_count` return 400 when the requested dates include a day before 2026-05-29.

- `page: optional string`

  Opaque cursor from a previous response's `next_page` field.

- `starting_date: optional string`

  UTC date in YYYY-MM-DD format. Start of a date range (inclusive). Use either `date` or `starting_date`, not both. No earlier than 2026-01-01.

  Enables rollup mode, which returns one row per entity aggregated over the whole range. Addable counters are summed across days. A distinct count is never summed where summing could double-count. Depending on the field, its range value is recomputed exactly over the window, approximate (typical error under 2%), null, or an exact per-day sum (for the creation-event counts, whose per-day values cannot overlap). Each field's own description says which applies.

  Data is typically available with a 1-day lag (varies by query; the error for a too-recent date names the latest available day) and may be revised by a few percent over the following days.

  format: date
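
A minimal sketch of the OR and AND rules for `filter[]`, combined with `group_by[]`. The helper name and the choice of connectors and product are illustrative assumptions.

```bash
# Hypothetical helper: per-user usage of two connectors in Claude Code.
# $1: date (YYYY-MM-DD)
connector_usage_by_user() {
    # Two connector_name filters are ORed; the product filter is ANDed:
    # (github OR atlassian) AND product = claude_code
    # With group_by[], order_by=connector_name or order without order_by returns 400, so neither is sent.
    curl -sS -G https://api.anthropic.com/v1/organizations/analytics/connectors \
        --data-urlencode "date=$1" \
        --data-urlencode 'filter[]=connector_name:github' \
        --data-urlencode 'filter[]=connector_name:atlassian' \
        --data-urlencode 'filter[]=product:claude_code' \
        --data-urlencode 'group_by[]=user_id' \
        -H 'anthropic-version: 2026-10-21' \
        -H "Authorization: Bearer $ANTHROPIC_API_KEY"
}
```

Calling `connector_usage_by_user 2026-06-15` should return rows that carry a `user_id` field in addition to the connector metrics.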

#### Headers

- `"anthropic-version": optional string`

  The version of the Claude API you want to use.

  Read more about versioning and our version history [here](https://platform.claude.com/docs/en/api/versioning?sdk=http).

#### Returns

- `data: array of BetaAnalyticsConnectorActivity`

  - `chat_metrics: BetaAnalyticsConnectorChatMetrics`

    Claude.ai activity metrics for a single connector on a given day.

    - `distinct_conversation_connector_used_count: number or null`

      Number of distinct conversations in which the connector was used. Approximate (typical error <2%) in date-range mode. Null on aggregated rows where a distinct count cannot be computed.

  - `claude_code_metrics: BetaAnalyticsConnectorClaudeCodeMetrics`

    Claude Code activity metrics for a single connector on a given day.

    - `distinct_session_connector_used_count: number or null`

      Number of distinct Claude Code sessions in which the connector was used. Approximate (typical error <2%) in date-range mode. Null on aggregated rows where a distinct count cannot be computed.

  - `connector_display_name: string or null`

    Human-readable display name for rows whose `connector_name` is an opaque connector id rather than a readable name, resolved at request time from the organization's connectors (including connectors that have since been removed). `connector_name` remains the row's stable key for sorting and pagination, and `filter[]=connector_name:{value}` also matches these rows by display name. Display names are not unique, and the same connector's claude.ai usage can appear under a separate row with a readable `connector_name`. Null when `connector_name` is already a readable name, when the id cannot be resolved to one of the organization's connectors, or when display-name resolution is not enabled for this organization.

  - `connector_name: string`

    Name of the connector. Some rows carry an opaque connector id here instead of a readable name; `connector_display_name` holds the resolved name for those rows.

  - `cowork_metrics: BetaAnalyticsConnectorCoworkMetrics`

    Cowork activity metrics for a single connector on a given day.

    - `distinct_session_connector_used_count: number or null`

      Number of distinct Cowork sessions in which the connector was used. Approximate (typical error <2%) in date-range mode. Null on aggregated rows where a distinct count cannot be computed.

  - `distinct_user_count: number`

    Number of distinct users who used the connector on the requested day or, in date-range mode, over the requested window. The range value is recomputed as an exact distinct count over the window, never a sum of per-day values.

  - `individual_auth_distinct_user_count: number or null`

    Number of distinct users whose use of this connector on the requested day ran on their individual credential, connected through their own consent flow. Companion bucket to `managed_auth_distinct_user_count`, whose description gives the measurement, attribution, and null rules for both fields. Users whose requests used no stored credential count in neither bucket.

  - `managed_auth_distinct_user_count: number or null`

    Number of distinct users whose use of this connector on the requested day ran on Enterprise Managed Auth (an organization-managed credential provisioned through the organization's identity provider), read from the token record each request used.

    Null, never 0, when any of the following holds: managed-auth reporting is not enabled for the organization; the value cannot be attributed to the row; no credentialed requests and no managed-token mint events (a managed credential being provisioned for a user's use of the connector) were observed that day; or the day predates 2026-07-01, the first day the backing data exists (forward-only data, no backfill).

    When credentialed requests or mint events were observed and attributed, both managed-auth fields (this one and `individual_auth_distinct_user_count`) populate, reporting 0 for a bucket with no users. The two counts are independent, not a partition: a user whose requests that day used both kinds of credential counts in both. Mint events carry user attribution but not surface attribution, so they count as observed auth activity on `user_id` and `rbac_group_id` cuts (attributed to the user the credential was provisioned for) but never on a cut that references `product` (group or filter).

    When the whole window starts on or after 2026-07-01, date-range rollup mode (`starting_date`/`ending_date`) computes both fields exactly over the window as distinct users with at least one qualifying day, and the null-versus-0 and mint-event rules apply to the window in place of the day. A range starting earlier reports every managed-auth field as null, never a partial-window value.

  - `office_metrics: BetaAnalyticsConnectorOfficeMetrics`

    Office Agent activity metrics for a single connector on a given day, broken out by Office product.

    - `excel: BetaAnalyticsConnectorOfficeProductMetrics`

      Office Agent activity metrics for a single connector on a given day within one Office product.

      - `distinct_session_connector_used_count: number or null`

        Number of distinct Office Agent sessions in which the connector was used. Approximate (typical error <2%) in date-range mode. Null on aggregated rows where a distinct count cannot be computed.

    - `outlook: BetaAnalyticsConnectorOfficeProductMetrics`

      Office Agent activity metrics for a single connector on a given day within one Office product.

    - `powerpoint: BetaAnalyticsConnectorOfficeProductMetrics`

      Office Agent activity metrics for a single connector on a given day within one Office product.

    - `word: BetaAnalyticsConnectorOfficeProductMetrics`

      Office Agent activity metrics for a single connector on a given day within one Office product.

  - `read_call_count: number or null`

    Number of connector tool calls on the requested day whose trusted read-only annotation marked them read-only. Call count, not distinct users. Every call recorded on a classified surface lands in exactly one of `read_call_count`, `write_call_count`, or `unclassified_call_count`, so the three sum to the day's classified calls.

    Classification is forward-only per surface: claude.ai from 2026-06-01, Claude Code from 2026-05-30, Claude in Office from 2026-05-29, and Cowork from 2026-06-02 (calls from Cowork clients that predate annotation forwarding land in `unclassified_call_count`). Null, never 0, when the value cannot be stated: the read/write split is not enabled for this organization, or the day predates 2026-05-29.

    For a date-range total, sum the per-day values, but treat a window that extends before 2026-05-29 as null rather than summing only its covered days. Date-range rollup mode (`starting_date`/`ending_date`) applies both rules server-side.

  - `unclassified_call_count: number or null`

    Number of connector tool calls on the requested day with no trusted read-only annotation. The annotation is optional in the MCP spec and is discarded when connector access controls are active, so unclassified calls are common. This field shows how much of the day's classified activity the read/write split actually covers. Call count, not distinct users. One of the three call-classification buckets; see `read_call_count` for the per-surface data-start dates, null conditions, and date-range guidance.

  - `write_call_count: number or null`

    Number of connector tool calls on the requested day whose trusted read-only annotation marked them not read-only. Call count, not distinct users. One of the three call-classification buckets; see `read_call_count` for the per-surface data-start dates, null conditions, and date-range guidance.

  - `chat_cowork_unified_metrics: optional BetaAnalyticsConnectorChatCoworkUnifiedMetrics or null`

    Connector use recorded while members had Chat and Cowork unified (Cowork's features inside claude.ai chat) turned on, split into chat conversations and Cowork sessions. A count is null in date-range mode where it cannot be computed. Omitted from the response where Chat and Cowork unified is not available.

    - `chat: BetaAnalyticsConnectorChatCoworkUnifiedChatMetrics`

      A connector's use in chat conversations recorded while members had
      Chat and Cowork unified turned on.

      - `distinct_conversation_connector_used_count: number or null`

        Same measure as `chat_metrics.distinct_conversation_connector_used_count`, for activity recorded while members had Chat and Cowork unified turned on. Approximate (typical error <2%) in date-range mode. Null on aggregated rows where a distinct count cannot be computed.

    - `sessions: BetaAnalyticsConnectorChatCoworkUnifiedSessionsMetrics`

      A connector's use in Cowork sessions recorded while members had
      Chat and Cowork unified turned on.

      - `distinct_session_connector_used_count: number or null`

        Same measure as `cowork_metrics.distinct_session_connector_used_count`, for activity recorded while members had Chat and Cowork unified turned on. Approximate (typical error <2%) in date-range mode. Null on aggregated rows where a distinct count cannot be computed.

  - `product: optional string or null`

    Product that produced this row's activity: one of `chat`, `claude_code`, `cowork`, `office_agent`, or `chat_cowork_unified` (Chat and Cowork unified). Present only when the request grouped by `product`. These are the canonical Cost & Usage product names; an `office_agent` row's per-surface breakdown is in its `office_metrics`. On `/plugins`, only `cowork`, `claude_code`, and `chat_cowork_unified` occur (the only surfaces with plugin attribution). On `/artifacts`, only `chat`, `claude_code`, `cowork`, and `chat_cowork_unified` occur (the surfaces that create artifacts). `/apps/chat/projects` does not support the product dimension (a `product` entry in `group_by[]` or `filter[]` there is rejected).

  - `rbac_group_id: optional string or null`

    Tagged RBAC group identifier (`rbac_group_...`), matching the spend-limits API spelling. Present only when the request grouped by `rbac_group_id`.

  - `rbac_group_name: optional string or null`

    Resolved RBAC group display name, alongside `rbac_group_id` when name resolution is available. Null if the group has been deleted or its name could not be resolved; `rbac_group_id` remains the stable key.

  - `user_id: optional string or null`

    Tagged user identifier (e.g. `user_...`). Present only when the request grouped by `user_id`.

- `next_page: string or null`

  Opaque cursor for the next page, or null if there are no more results.
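
The call-count rules above can be sketched client-side: a range total that stays null if any day is null, and the share of classified calls that the read/write split covers. The helper names and numbers are illustrative, and the sketch assumes values are already extracted from responses, with JSON null arriving as the literal text `null`.

```bash
# Hypothetical helper: sum per-day call counts from stdin, one per line.
# A single null day makes the whole window null instead of a partial sum.
sum_range() {
    awk '
        $1 == "null" { missing = 1; next }
        { total += $1 }
        END { if (missing) print "null"; else print total + 0 }'
}

# Hypothetical helper: percentage of classified calls marked read or write.
# $1: read_call_count, $2: write_call_count, $3: unclassified_call_count
split_coverage() {
    awk -v r="$1" -v w="$2" -v u="$3" 'BEGIN {
        if (r == "null" || w == "null" || u == "null" || r + w + u == 0)
            print "null"
        else
            printf "%.1f%%\n", 100 * (r + w) / (r + w + u)
    }'
}

printf '%s\n' 12 30 8 | sum_range      # 50
printf '%s\n' null 30 8 | sum_range    # null
split_coverage 60 20 20                # 80.0%
```

Rollup mode already applies the summing rule server-side, so `sum_range` is mainly useful when working from stored per-day responses.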

#### Example

```bash
curl https://api.anthropic.com/v1/organizations/analytics/connectors \
    -H 'anthropic-version: 2026-10-21' \
    -H "Authorization: Bearer $ANTHROPIC_API_KEY"
```

##### Response (200)

```json
{
  "data": [
    {
      "chat_metrics": {
        "distinct_conversation_connector_used_count": 0
      },
      "claude_code_metrics": {
        "distinct_session_connector_used_count": 0
      },
      "connector_display_name": "connector_display_name",
      "connector_name": "connector_name",
      "cowork_metrics": {
        "distinct_session_connector_used_count": 0
      },
      "distinct_user_count": 0,
      "individual_auth_distinct_user_count": 0,
      "managed_auth_distinct_user_count": 0,
      "office_metrics": {
        "excel": {
          "distinct_session_connector_used_count": 0
        },
        "outlook": {
          "distinct_session_connector_used_count": 0
        },
        "powerpoint": {
          "distinct_session_connector_used_count": 0
        },
        "word": {
          "distinct_session_connector_used_count": 0
        }
      },
      "read_call_count": 0,
      "unclassified_call_count": 0,
      "write_call_count": 0,
      "chat_cowork_unified_metrics": {
        "chat": {
          "distinct_conversation_connector_used_count": 0
        },
        "sessions": {
          "distinct_session_connector_used_count": 0
        }
      },
      "product": "product",
      "rbac_group_id": "rbac_group_id",
      "rbac_group_name": "rbac_group_name",
      "user_id": "user_id"
    }
  ],
  "next_page": "next_page"
}
```
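
One way to follow `next_page` until it is null is sketched below. The helper name is hypothetical, and the sketch assumes that the original query parameters are resent with each `page` cursor and that the cursor contains no JSON escape sequences.

```bash
# Hypothetical helper: print every page of connector usage for one day.
# $1: date (YYYY-MM-DD)
fetch_all_connector_pages() {
    local day="$1" page='' body
    while :; do
        # Send the page parameter only after the first request.
        if [ -n "$page" ]; then
            set -- --data-urlencode "page=$page"
        else
            set --
        fi
        # Assumption: date is resent alongside the cursor.
        body=$(curl -sS --fail -G \
            https://api.anthropic.com/v1/organizations/analytics/connectors \
            --data-urlencode "date=$day" "$@" \
            -H 'anthropic-version: 2026-10-21' \
            -H "Authorization: Bearer $ANTHROPIC_API_KEY") || return 1
        printf '%s\n' "$body"
        # A null next_page does not match the pattern, so page becomes empty.
        page=$(printf '%s\n' "$body" |
            sed -n 's/.*"next_page": *"\([^"]*\)".*/\1/p')
        [ -n "$page" ] || break
    done
}
```

The `sed` extraction keeps the sketch dependency-free; a JSON parser such as `jq` is the more robust choice in production scripts.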

## Organization › Analytics › Plugins

### Get Plugin Usage

**GET** `/v1/organizations/analytics/plugins`

Get per-plugin install and invocation usage for a given day, with pagination.

Returns plugin usage metrics for the organization across Claude Code,
Cowork, and Chat and Cowork unified (Cowork's features inside claude.ai
chat), sorted by plugin name. The `plugin_name` value `third-party` is an
aggregate bucket, not a plugin: it collects plugin activity, from any
surface, for which the reporting client did not provide a plugin name. An
organization's own plugins can therefore contribute both to their own
named rows and to this bucket.

The `plugin_name` value `anthropic-skills` is usually not a plugin that
members installed. It collects use of skills that the Claude desktop app
adds to some of the Cowork and Claude Code sessions it runs, such as
Anthropic's built-in skills and skills enabled on a member's account.
Skills used in chat or in cloud sessions almost never add to this row, so
its counts can fall even when skill use does not, for example when work
moves to chat or cloud sessions after Chat and Cowork unified is turned on.

Skill use recorded without any plugin does not appear in any `/plugins`
row. `third-party` does not collect it, because that row is for plugins
whose name was not provided. Outside those desktop sessions, such skill
use can include skills enabled on a member's account. Use `/skills` to
track skill use.

Use `group_by[]` to break usage out per member, per RBAC group, or per
product surface, and `filter[]` to scope results; the parameter
descriptions list the supported dimensions. Requires an API key with the
`read:analytics` scope. `starting_date` and `ending_date` select
date-range rollup mode, as on `/skills`.
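
When totaling plugin usage, it can help to report the two special rows separately from named plugins. A minimal sketch, assuming rows have already been reduced to tab-separated `plugin_name` and `invocation_count` pairs; the helper name, `example-plugin`, and the counts are made up.

```bash
# Hypothetical helper: separate named plugins from the two special rows.
# stdin: plugin_name<TAB>invocation_count, one row per line
split_plugin_invocations() {
    awk -F '\t' '
        $1 == "third-party" || $1 == "anthropic-skills" { special[$1] += $2; next }
        { named += $2 }
        END {
            printf "named %d\n", named
            printf "third-party %d\n", special["third-party"]
            printf "anthropic-skills %d\n", special["anthropic-skills"]
        }'
}

printf '%s\t%s\n' serena 40 example-plugin 5 third-party 25 anthropic-skills 10 |
    split_plugin_invocations
# named 45
# third-party 25
# anthropic-skills 10
```

The `named` total can understate use of an organization's own plugins, since some of that activity may land in `third-party`.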

#### Query parameters

- `date: optional string`

  UTC date in YYYY-MM-DD format. The day to get plugin usage for. Data is typically available with a 1-day lag (varies by query; the error for a too-recent date names the latest available day) and may be revised by a few percent over the following days. No earlier than 2026-01-01.

  format: date

- `ending_date: optional string`

  UTC date in YYYY-MM-DD format. End of the date range (exclusive); only valid with `starting_date`, and at most 366 days after it. Data is typically available with a 1-day lag (varies by query; the error for a too-recent date names the latest available day), so this can be at most today. When omitted, it defaults to today, resolved once when the first page is served and reused for the rest of the pagination sequence.

  format: date

- `"filter[]": optional array of string`

  Filters as `dimension:value`, e.g. `filter[]=rbac_group_id:{id}`. Repeat the parameter to combine filters: values within one dimension are combined with OR, and different dimensions are combined with AND. Supported dimensions on this endpoint: `plugin_name`, `product`, `rbac_group_id`, `user_id`. An unsupported dimension returns 400. At most 100 entries.

  Value forms: `plugin_name` matches case-insensitively. `product` is `chat_cowork_unified`, `claude_code`, or `cowork` (the only surfaces with plugin attribution); `chat_cowork_unified` is accepted only where Chat and Cowork unified is available. `rbac_group_id` takes the tagged id (`rbac_group_...`, as emitted in responses and by the spend-limits API) or a bare group UUID, and matches users who held the group at any point during each covered UTC day (time-of-usage attribution). `user_id` takes a tagged user id (`user_...`), as emitted in responses.

  maxItems: 100

- `"group_by[]": optional array of BetaAnalyticsPluginGroupBy`

  Dimensions to break results out by (e.g. `group_by[]=user_id`). Supported on this endpoint: `product`, `rbac_group_id`, `user_id`. On this endpoint `product` takes the values `chat_cowork_unified`, `claude_code`, or `cowork` only (the surfaces with plugin attribution). Grouped rows carry the requested dimension values as additional fields and paginate like ungrouped responses via `next_page`; an unsupported dimension returns 400. `rbac_group_id` attributes a user to every group they held at any point during each covered UTC day, so grouped rows are not an exclusive partition and can sum above org-level totals. At most 100 entries.

  maxItems: 100

  - `"product"`

  - `"rbac_group_id"`

  - `"user_id"`

- `limit: optional number`

  Number of results per page (1-1000, default 100).

  minimum: 1, maximum: 1000

- `order: optional BetaAnalyticsOrder`

  Sort direction: `asc` or `desc`. Applies to `order_by`, or to the endpoint's default sort field when `order_by` is omitted. Defaults to `asc` for the endpoint's sort column and to `desc` when `order_by` names a metric (a top-N ranking).

  - `"asc"`

  - `"desc"`

- `order_by: optional string`

  Sort field. Supported on this endpoint: `plugin_name`, `distinct_user_count`, `install_count`, `invocation_count`. An unsupported value returns 400. The default is `plugin_name`. Sending it, or `order` without `order_by`, returns 400 if the request also has `group_by[]` or a filter on `product`, `rbac_group_id`, or `user_id`.

- `page: optional string`

  Opaque cursor from a previous response's `next_page` field.

- `starting_date: optional string`

  UTC date in YYYY-MM-DD format. Start of a date range (inclusive). Use either `date` or `starting_date`, not both. No earlier than 2026-01-01.

  Enables rollup mode, which returns one row per entity aggregated over the whole range. Addable counters are summed across days. A distinct count is never summed where summing could double-count. Depending on the field, its range value is recomputed exactly over the window, approximate (typical error under 2%), null, or an exact per-day sum (for the creation-event counts, whose per-day values cannot overlap). Each field's own description says which applies.

  Data is typically available with a 1-day lag (varies by query; the error for a too-recent date names the latest available day) and may be revised by a few percent over the following days.

  format: date
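
A minimal sketch of a rollup request that shows the inclusive start and exclusive end of a date range. The helper name and the dates in the usage line are illustrative assumptions.

```bash
# Hypothetical helper: most-invoked plugins over a date range.
# $1: starting_date (inclusive), $2: ending_date (exclusive)
top_plugins_in_range() {
    # invocation_count is a metric, so the sort direction defaults to desc.
    curl -sS -G https://api.anthropic.com/v1/organizations/analytics/plugins \
        --data-urlencode "starting_date=$1" \
        --data-urlencode "ending_date=$2" \
        --data-urlencode 'order_by=invocation_count' \
        --data-urlencode 'limit=10' \
        -H 'anthropic-version: 2026-10-21' \
        -H "Authorization: Bearer $ANTHROPIC_API_KEY"
}
```

To cover all of March 2026, pass the first day of April as the end: `top_plugins_in_range 2026-03-01 2026-04-01`. Passing `2026-03-31` would drop the last day of the month.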

#### Headers

- `"anthropic-version": optional string`

  The version of the Claude API you want to use.

  Read more about versioning and our version history [here](https://platform.claude.com/docs/en/api/versioning?sdk=http).

#### Returns

- `data: array of BetaAnalyticsPluginActivity`

  - `claude_code_metrics: BetaAnalyticsPluginClaudeCodeMetrics`

    Claude Code activity metrics for a single plugin on a given day.

    - `distinct_session_plugin_used_count: number or null`

      Number of distinct Claude Code sessions in which the plugin was invoked. Null on aggregated rows where a distinct count cannot be computed.

  - `cowork_metrics: BetaAnalyticsPluginCoworkMetrics`

    Cowork activity metrics for a single plugin on a given day.

    - `distinct_session_plugin_used_count: number or null`

      Number of distinct Cowork sessions in which the plugin was invoked. Null on aggregated rows where a distinct count cannot be computed.

  - `distinct_user_count: number`

    Number of distinct users with recorded install or invocation activity for the plugin (install-only users count) on the requested day or, in date-range mode, over the requested window. The range value is recomputed as an exact distinct count over the window, never a sum of per-day values.

  - `install_count: number or null`

    Number of distinct users who installed the plugin on the requested day or, in date-range mode, over the requested window. The range value is recomputed as an exact distinct count over the window, never a sum of per-day values.

  - `invocation_count: number`

    Number of plugin invocations on the requested day.

  - `organization_plugin_id: string or null`

    ID of the organization's own plugin that matches this row, or null if there's no match or the ID is unknown. The Plugins API uses the same ID. Usage reported for this ID may include other plugins with the same name. A future API version will move this ID to `plugin_id`.

  - `plugin_id: string or null`

    Same as `qualified_plugin_name`. A future API version will return the plugin's ID here instead.

  - `plugin_name: string`

    Name of the plugin.

  - `qualified_plugin_name: string or null`

    Plugin and marketplace name (e.g. `serena@claude-plugins-official`). Null if it isn't known.

  - `chat_cowork_unified_metrics: optional BetaAnalyticsPluginChatCoworkUnifiedMetrics or null`

    Plugin use recorded while members had Chat and Cowork unified (Cowork's features inside claude.ai chat) turned on. A count is null in date-range mode where it cannot be computed. Omitted from the response where Chat and Cowork unified is not available.

    - `distinct_session_plugin_used_count: number or null`

      Same measure as `cowork_metrics.distinct_session_plugin_used_count`, for activity recorded while members had Chat and Cowork unified turned on. Null on aggregated rows where a distinct count cannot be computed.

  - `product: optional string or null`

    Product that produced this row's activity: one of `chat`, `claude_code`, `cowork`, `office_agent`, or `chat_cowork_unified` (Chat and Cowork unified). These are the canonical Cost & Usage product names; an `office_agent` row's per-surface breakdown is in its `office_metrics`. On `/plugins` only `cowork`, `claude_code` and `chat_cowork_unified` occur (the only surfaces with plugin attribution); on `/artifacts` only `chat`, `claude_code`, `cowork` and `chat_cowork_unified` occur (the surfaces that create artifacts); `/apps/chat/projects` does not support the product dimension (a `product` entry in `group_by[]` or `filter[]` there is rejected). Present only when the request grouped by `product`.

  - `rbac_group_id: optional string or null`

    Tagged RBAC group identifier (`rbac_group_...`), matching the spend-limits API spelling. Present only when the request grouped by `rbac_group_id`.

  - `rbac_group_name: optional string or null`

    Resolved RBAC group display name, alongside `rbac_group_id` when name resolution is available. Null if the group has been deleted or its name could not be resolved; `rbac_group_id` remains the stable key.

  - `user_id: optional string or null`

    Tagged user identifier (e.g. `user_...`). Present only when the request grouped by `user_id`.

- `next_page: string or null`

  Opaque cursor for the next page, or null if there are no more results.

#### Example

```bash
curl https://api.anthropic.com/v1/organizations/analytics/plugins \
    -H 'anthropic-version: 2026-10-21' \
    -H "Authorization: Bearer $ANTHROPIC_API_KEY"
```

##### Response (200)

```json
{
  "data": [
    {
      "claude_code_metrics": {
        "distinct_session_plugin_used_count": 0
      },
      "cowork_metrics": {
        "distinct_session_plugin_used_count": 0
      },
      "distinct_user_count": 0,
      "install_count": 0,
      "invocation_count": 0,
      "organization_plugin_id": "organization_plugin_id",
      "plugin_id": "plugin_id",
      "plugin_name": "plugin_name",
      "qualified_plugin_name": "qualified_plugin_name",
      "chat_cowork_unified_metrics": {
        "distinct_session_plugin_used_count": 0
      },
      "product": "product",
      "rbac_group_id": "rbac_group_id",
      "rbac_group_name": "rbac_group_name",
      "user_id": "user_id"
    }
  ],
  "next_page": "next_page"
}
```
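
The `product` field appears only on grouped rows, so a minimal sketch of a grouped request may help. It assumes this endpoint accepts `date` and `group_by[]` in the same form as the other analytics endpoints; the function name `plugins_by_product` is hypothetical.

```bash
# Hypothetical helper: one day of plugin usage, broken out by product surface.
# Assumption: /plugins takes `date` and `group_by[]` like the other analytics endpoints.
# $1: UTC day in YYYY-MM-DD format
plugins_by_product() {
  # -G sends each -d value as a query parameter on a GET request.
  curl -G https://api.anthropic.com/v1/organizations/analytics/plugins \
      -H 'anthropic-version: 2026-10-21' \
      -H "Authorization: Bearer $ANTHROPIC_API_KEY" \
      -d "date=$1" \
      -d 'group_by[]=product'
}
```

With a call such as `plugins_by_product 2026-09-01`, each row's `product` should be `cowork`, `claude_code`, or `chat_cowork_unified`.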

## Organization › Analytics › Skills

### Get Skill Usage

**GET** `/v1/organizations/analytics/skills`

Get per-skill usage for a given day or date range, with cursor-based pagination.

Returns skill usage metrics for the organization, sorted by skill name by default.
Use `group_by[]` to break usage out per member, per RBAC group, or per
product surface, and `filter[]` to scope results; the parameter
descriptions list the supported dimensions. Available to organizations
on a Claude Enterprise plan. Requires an API key with the
`read:analytics` scope.
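
As a minimal sketch of how `group_by[]` and `filter[]` combine, the following requests per-member rows for one RBAC group, limited to Claude Code or Cowork activity. The function name `skills_for_group` is hypothetical, and the group ID is supplied by the caller.

```bash
# Hypothetical helper: per-member skill usage for one RBAC group on one day.
# $1: UTC day in YYYY-MM-DD format
# $2: tagged group ID (rbac_group_...) or bare group UUID
skills_for_group() {
  # The two `product` filters are ORed with each other, then ANDed with the
  # `rbac_group_id` filter. No `order` or `order_by` is sent.
  curl -G https://api.anthropic.com/v1/organizations/analytics/skills \
      -H 'anthropic-version: 2026-10-21' \
      -H "Authorization: Bearer $ANTHROPIC_API_KEY" \
      -d "date=$1" \
      -d 'group_by[]=user_id' \
      -d 'filter[]=product:claude_code' \
      -d 'filter[]=product:cowork' \
      --data-urlencode "filter[]=rbac_group_id:$2"
}
```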

#### Query parameters

- `date: optional string`

  UTC date in YYYY-MM-DD format. The day to get skill usage for. Data is typically available with a 1-day lag (varies by query; the error for a too-recent date names the latest available day) and may be revised by a few percent over the following days. No earlier than 2026-01-01.

  format: date

- `ending_date: optional string`

  UTC date in YYYY-MM-DD format. End of the date range (exclusive); only valid with `starting_date`. Data is typically available with a 1-day lag (varies by query; the error for a too-recent date names the latest available day), so this can be at most today. When omitted, it defaults to today, resolved once when the first page is served and reused for the rest of the pagination sequence. At most 366 days after `starting_date`.

  format: date

- `"filter[]": optional array of string`

  Filters as `dimension:value`, e.g. `filter[]=rbac_group_id:{id}`. Repeat the parameter to combine filters: entries for the same dimension are ORed, and entries for different dimensions are ANDed. Supported dimensions on this endpoint: `product`, `rbac_group_id`, `share_status`, `skill_name`, `user_id`. An unsupported dimension returns 400. At most 100 entries.

  Value forms: `product` is one of `chat_cowork_unified`, `chat`, `claude_code`, `cowork`, or `office_agent` (`chat_cowork_unified` is accepted only where Chat and Cowork unified is available); `rbac_group_id` takes the tagged ID (`rbac_group_...`, as emitted in responses and by the spend-limits API) or a bare group UUID, and matches users who held the group at any point during each covered UTC day (time-of-usage attribution); `share_status` is one of `organization`, `private`, or `public`; `skill_name` matches case-insensitively; `user_id` takes a tagged user ID (`user_...`), as emitted in responses.

  maxItems: 100

- `"group_by[]": optional array of BetaAnalyticsSkillGroupBy`

  Dimensions to break results out by (e.g. `group_by[]=user_id`). Supported on this endpoint: `product`, `rbac_group_id`, `user_id`. Grouped rows carry the requested dimension values as additional fields and paginate like ungrouped responses via `next_page`; an unsupported dimension returns 400. `rbac_group_id` attributes a user to every group they held at any point during each covered UTC day, so grouped rows are not an exclusive partition and can sum above org-level totals. At most 100 entries.

  maxItems: 100

  - `"product"`

  - `"rbac_group_id"`

  - `"user_id"`

- `limit: optional number`

  Number of results per page (1-1000, default 100).

  minimum: 1, maximum: 1000

- `order: optional BetaAnalyticsOrder`

  Sort direction: `asc` or `desc`. Defaults to `asc` for the endpoint's sort column and to `desc` when `order_by` names a metric (a top-N ranking). Applies to `order_by`, or to the endpoint's default sort field when `order_by` is omitted.

  - `"asc"`

  - `"desc"`

- `order_by: optional string`

  Sort field. Supported on this endpoint: `skill_name`, `attributed_list_price`, `distinct_user_count`, `estimated_overage_spend`, `invocation_count`. An unsupported value returns 400. The default is `skill_name`. Sending it, or `order` without `order_by`, returns 400 if the request also has `group_by[]` or a filter on `product`, `rbac_group_id`, or `user_id`.

- `page: optional string`

  Opaque cursor from a previous response's `next_page` field.

- `starting_date: optional string`

  UTC date in YYYY-MM-DD format. Start of a date range (inclusive). Use either `date` or `starting_date`, not both. Data is typically available with a 1-day lag (varies by query; the error for a too-recent date names the latest available day) and may be revised by a few percent over the following days. No earlier than 2026-01-01.

  Enables rollup mode: one row per entity, aggregated over the whole range. Addable counters are summed across days; a distinct count is never summed where summing could double-count. Depending on the field, its range value is recomputed exactly over the window, approximate (typical error under 2%), null, or, for the creation-event counts whose per-day values cannot overlap, a per-day sum that is itself exact. Each field's own description says which applies.

  format: date
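
Rollup mode and metric ordering together give a top-N ranking over a window. The sketch below uses only the parameters listed above; the function name `top_skills` is hypothetical.

```bash
# Hypothetical helper: the most-invoked skills over a date range.
# $1: starting_date (inclusive), $2: ending_date (exclusive), $3: number of rows
top_skills() {
  # `order` is omitted because it defaults to desc when order_by names a metric.
  curl -G https://api.anthropic.com/v1/organizations/analytics/skills \
      -H 'anthropic-version: 2026-10-21' \
      -H "Authorization: Bearer $ANTHROPIC_API_KEY" \
      -d "starting_date=$1" \
      -d "ending_date=$2" \
      -d 'order_by=invocation_count' \
      -d "limit=$3"
}
```

Because `ending_date` is exclusive, `top_skills 2026-09-01 2026-10-01 10` covers September 1 through September 30.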

#### Headers

- `"anthropic-version": optional string`

  The version of the Claude API you want to use.

  Read more about versioning and our version history [here](https://platform.claude.com/docs/en/api/versioning?sdk=http).

#### Returns

- `data: array of BetaAnalyticsSkillActivity`

  - `attributed_list_price: string or null`

    List-price (rate-card) value of the member requests attributed to this skill, as a decimal string in the minor unit of `currency` (cents for USD). It comes from Claude Code, Cowork, and Office Agent request-level attribution and measures the value of requests that involved the skill, not the skill's incremental cost. Unlike `estimated_overage_spend`, it reflects usage value regardless of how the usage was funded (seat-covered usage counts), but it is undiscounted and does not tie to billed spend or the organization's spend reporting.

    claude.ai chat usage carries no request-level attribution and contributes nothing: the field is null on `chat` product rows, and on ungrouped rows it covers only the Claude Code, Cowork, and Office Agent share (null when no attributable usage exists). It is also null under the same conditions as `estimated_overage_spend`: when spend reporting is not enabled for this organization, and on `office_agent` product cuts dated before 2026-06-18 (the Office Agent attribution data-start). "0" means attributable usage existed but none was attributed to this skill.

    Addable across days: date-range rollup mode returns the window's sum. On `group_by[]` and `filter[]` shapes, both amounts can total below the ungrouped value for the same skill over the same date or range, because spend attributed to a member–skill pair with no counted usage on that day is excluded from those cuts.

  - `chat_metrics: BetaAnalyticsSkillChatMetrics`

    Claude.ai activity metrics for a single skill on a given day.

    - `distinct_conversation_skill_used_count: number or null`

      Number of distinct conversations in which the skill was used. A skill counts as used only when it is explicitly activated — the model (or the user, via the skill's slash command) invokes it, reading its instructions into context as part of that activation. Skills that are merely installed or listed as available, or whose content reaches the context without an activation (preloaded, hook-injected, or read as a plain file), are not counted. Approximate (typical error <2%) in date-range mode. Null on aggregated rows where a distinct count cannot be computed.

  - `claude_code_metrics: BetaAnalyticsSkillClaudeCodeMetrics`

    Claude Code activity metrics for a single skill on a given day.

    - `distinct_session_skill_used_count: number or null`

      Number of distinct Claude Code sessions in which the skill was used. A skill counts as used only when it is explicitly activated — the model (or the user, via the skill's slash command) invokes it, reading its instructions into context as part of that activation. Skills that are merely installed or listed as available, or whose content reaches the context without an activation (preloaded, hook-injected, or read as a plain file), are not counted. Approximate (typical error <2%) in date-range mode. Null on aggregated rows where a distinct count cannot be computed.

  - `cowork_metrics: BetaAnalyticsSkillCoworkMetrics`

    Cowork activity metrics for a single skill on a given day.

    - `distinct_session_skill_used_count: number or null`

      Number of distinct Cowork sessions in which the skill was used. A skill counts as used only when it is explicitly activated — the model (or the user, via the skill's slash command) invokes it, reading its instructions into context as part of that activation. Skills that are merely installed or listed as available, or whose content reaches the context without an activation (preloaded, hook-injected, or read as a plain file), are not counted. Approximate (typical error <2%) in date-range mode. Null on aggregated rows where a distinct count cannot be computed.

  - `currency: string or null`

    Currency for this row's monetary fields (`estimated_overage_spend` and `attributed_list_price`), as an uppercase ISO-4217 code. Always "USD" when either amount is populated; null whenever both amounts are null.

  - `distinct_user_count: number`

    Number of distinct users who used the skill on the requested day. In date-range mode, it is recomputed as an exact distinct count over the requested window, never a sum of per-day values. A skill counts as used only when it is explicitly activated: the model (or the user, via the skill's slash command) invokes it, reading its instructions into context as part of that activation. Skills that are merely installed or listed as available, or whose content reaches the context without an activation (preloaded, hook-injected, or read as a plain file), are not counted.

  - `enable_count: number or null`

    Number of distinct accounts that enabled this skill on the requested day (claude.ai only; the skill analog of plugin `install_count`). Null when enable reporting is not enabled for this organization. The count is org-wide, so it is also null when the request scopes to `user_id`, `rbac_group_id`, or `product` via `group_by[]` or `filter[]` (an org-wide count would be misleading on per-cut rows). This is a distinct count, not an event count: summing across days double-counts members who enable the skill on more than one day, so it is also null in date-range rollup mode (`starting_date`/`ending_date`).

  - `estimated_overage_spend: string or null`

    Estimated overage spend attributed to this skill, as a decimal string in the minor unit of `currency` (cents for USD; "1250" is $12.50, fractional cents possible). Each member's daily post-discount, pre-credit metered overage spend is allocated across the skills that member used. This is the same cost basis as the organization's spend reporting and the Cost & Usage API, so per-skill figures are directly comparable; spend with no skill attribution (including any member-day without skill invocations) is not represented, so skill rows sum to at most those totals.

    Overage only: usage covered by included seat allowances bills nothing and allocates $0 here. See `attributed_list_price` for the funding-independent usage-value companion. Claude Code, Cowork, and Office Agent spend use request-level skill attribution; claude.ai chat spend is approximated proportionally to skill-invoking messages. This is an estimate, not a billing number, and it is the cost of the requests or messages that involved the skill, not the skill's incremental cost (the same request would still have cost something without the skill active).

    "0" means no overage spend was attributed. Null when spend reporting is not enabled for this organization, and on `office_agent` product cuts dated before 2026-06-18 (the Office Agent attribution data-start). Addable across days: date-range rollup mode (`starting_date`/`ending_date`) returns the window's sum. With `group_by[]=user_id`, each row carries the user's own attributed spend. On `group_by[]` and `filter[]` shapes, both amounts can total below the ungrouped value for the same skill over the same date or range, because spend attributed to a member–skill pair with no counted usage on that day is excluded from those cuts.

  - `invocation_count: number or null`

    Total number of times this skill was invoked on the requested day (the skill analog of plugin `invocation_count`). Unlike `distinct_user_count`, which counts users, this counts uses. A skill counts as used only when it is explicitly activated: the model (or the user, via the skill's slash command) invokes it, reading its instructions into context as part of that activation. Skills that are merely installed or listed as available, or whose content reaches the context without an activation (preloaded, hook-injected, or read as a plain file), are not counted. Null when invocation reporting is not enabled for this organization. Sum across a date range for total uses in the window; date-range rollup mode (`starting_date`/`ending_date`) returns this sum directly.

  - `office_metrics: BetaAnalyticsSkillOfficeMetrics`

    Office Agent activity metrics for a single skill on a given day, broken out by Office product.

    - `excel: BetaAnalyticsSkillOfficeProductMetrics`

      Office Agent activity metrics for a single skill on a given day within one Office product.

      - `distinct_session_skill_used_count: number or null`

        Number of distinct Office Agent sessions in which the skill was used. A skill counts as used only when it is explicitly activated — the model (or the user, via the skill's slash command) invokes it, reading its instructions into context as part of that activation. Skills that are merely installed or listed as available, or whose content reaches the context without an activation (preloaded, hook-injected, or read as a plain file), are not counted. Approximate (typical error <2%) in date-range mode. Null on aggregated rows where a distinct count cannot be computed.

    - `outlook: BetaAnalyticsSkillOfficeProductMetrics`

      Office Agent activity metrics for a single skill on a given day within one Office product.

    - `powerpoint: BetaAnalyticsSkillOfficeProductMetrics`

      Office Agent activity metrics for a single skill on a given day within one Office product.

    - `word: BetaAnalyticsSkillOfficeProductMetrics`

      Office Agent activity metrics for a single skill on a given day within one Office product.

  - `plugin_id: string or null`

    ID of the plugin that the skill came from, as the Plugins API returns it. Null if that isn't known, and for Anthropic's plugins.

  - `share_status: "organization" or "private" or "public" or null`

    Skill share status (claude.ai only): one of `private`, `organization`, or `public`. Null for skills used only in Claude Code or Office (no per-skill share-status concept) and when share-status reporting is not yet available for the organization. Filterable via `filter[]=share_status:{value}`.

    - `"organization"`

    - `"private"`

    - `"public"`

  - `skill_display_name: string or null`

    Human-readable display name for rows whose `skill_name` is an opaque skill ID (user/organization skill types and plugin-delivered skills, whose user-defined names are generally withheld from usage reports). Names resolve for organization-shared skills and for skills delivered by the organization's own plugins (its plugin marketplaces and its library); plugin skill names are shown without their 'plugin:' prefix. The literal 'unknown' bucket row gets a fixed 'Unknown skill' label.

    For a member's own skill (private or personal-plugin), the field is null unless the skill's owner used it from Claude Code or Cowork in the requested period, in which case it shows the name that client reported at the time. Apart from that, the names of members' own skills are not disclosed to analytics-key holders. Also null for Anthropic-provided plugin skills (not resolved), for an organization skill or plugin whose name can no longer be found (for example, one since deleted), when `skill_name` is already a display name, or when display-name resolution is not enabled for this organization.

  - `skill_name: string`

    Name of the skill.

  - `chat_cowork_unified_metrics: optional BetaAnalyticsSkillChatCoworkUnifiedMetrics or null`

    Skill use recorded while members had Chat and Cowork unified (Cowork's features inside claude.ai chat) turned on, split into chat conversations and Cowork sessions. A count is null in date-range mode where it cannot be computed. Omitted from the response where Chat and Cowork unified is not available.

    - `chat: BetaAnalyticsSkillChatCoworkUnifiedChatMetrics`

      A skill's use in chat conversations recorded while members had
      Chat and Cowork unified turned on.

      - `distinct_conversation_skill_used_count: number or null`

        Same measure as `chat_metrics.distinct_conversation_skill_used_count`, for activity recorded while members had Chat and Cowork unified turned on. Approximate (typical error <2%) in date-range mode. Null on aggregated rows where a distinct count cannot be computed.

    - `sessions: BetaAnalyticsSkillChatCoworkUnifiedSessionsMetrics`

      A skill's use in Cowork sessions recorded while members had Chat
      and Cowork unified turned on.

      - `distinct_session_skill_used_count: number or null`

        Same measure as `cowork_metrics.distinct_session_skill_used_count`, for activity recorded while members had Chat and Cowork unified turned on. Approximate (typical error <2%) in date-range mode. Null on aggregated rows where a distinct count cannot be computed.

  - `product: optional string or null`

    Product that produced this row's activity: one of `chat`, `claude_code`, `cowork`, `office_agent`, or `chat_cowork_unified` (Chat and Cowork unified). These are the canonical Cost & Usage product names; an `office_agent` row's per-surface breakdown is in its `office_metrics`. On `/plugins` only `cowork`, `claude_code` and `chat_cowork_unified` occur (the only surfaces with plugin attribution); on `/artifacts` only `chat`, `claude_code`, `cowork` and `chat_cowork_unified` occur (the surfaces that create artifacts); `/apps/chat/projects` does not support the product dimension (a `product` entry in `group_by[]` or `filter[]` there is rejected). Present only when the request grouped by `product`.

  - `rbac_group_id: optional string or null`

    Tagged RBAC group identifier (`rbac_group_...`), matching the spend-limits API spelling. Present only when the request grouped by `rbac_group_id`.

  - `rbac_group_name: optional string or null`

    Resolved RBAC group display name, alongside `rbac_group_id` when name resolution is available. Null if the group has been deleted or its name could not be resolved; `rbac_group_id` remains the stable key.

  - `user_id: optional string or null`

    Tagged user identifier (e.g. `user_...`). Present only when the request grouped by `user_id`.

- `next_page: string or null`

  Opaque cursor for the next page, or null if there are no more results.
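
The two monetary fields are minor-unit strings in which "0" and null mean different things. A minimal display sketch follows, assuming USD and assuming a JSON null has already been extracted as the literal text `null`; the function name `format_usd` and the `n/a` label are hypothetical.

```bash
# Hypothetical helper: render a cents string (USD minor unit) for display.
# Assumption: a JSON null arrives here as the literal text "null".
format_usd() {
  if [ "$1" = "null" ]; then
    # Not reported, which is different from a zero amount.
    echo "n/a"
  else
    # Convert cents to dollars and round to two decimals for display.
    LC_ALL=C awk -v cents="$1" 'BEGIN { printf "$%.2f\n", cents / 100 }'
  fi
}

format_usd 1250   # prints $12.50
format_usd 0      # prints $0.00
format_usd null   # prints n/a
```

Rounding here drops fractional cents, so it is best applied after any summing rather than before.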

#### Example

```bash
curl https://api.anthropic.com/v1/organizations/analytics/skills \
    -H 'anthropic-version: 2026-10-21' \
    -H "Authorization: Bearer $ANTHROPIC_API_KEY"
```

##### Response (200)

```json
{
  "data": [
    {
      "attributed_list_price": "attributed_list_price",
      "chat_metrics": {
        "distinct_conversation_skill_used_count": 0
      },
      "claude_code_metrics": {
        "distinct_session_skill_used_count": 0
      },
      "cowork_metrics": {
        "distinct_session_skill_used_count": 0
      },
      "currency": "currency",
      "distinct_user_count": 0,
      "enable_count": 0,
      "estimated_overage_spend": "estimated_overage_spend",
      "invocation_count": 0,
      "office_metrics": {
        "excel": {
          "distinct_session_skill_used_count": 0
        },
        "outlook": {
          "distinct_session_skill_used_count": 0
        },
        "powerpoint": {
          "distinct_session_skill_used_count": 0
        },
        "word": {
          "distinct_session_skill_used_count": 0
        }
      },
      "plugin_id": "plugin_id",
      "share_status": "organization",
      "skill_display_name": "skill_display_name",
      "skill_name": "skill_name",
      "chat_cowork_unified_metrics": {
        "chat": {
          "distinct_conversation_skill_used_count": 0
        },
        "sessions": {
          "distinct_session_skill_used_count": 0
        }
      },
      "product": "product",
      "rbac_group_id": "rbac_group_id",
      "rbac_group_name": "rbac_group_name",
      "user_id": "user_id"
    }
  ],
  "next_page": "next_page"
}
```
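
To read every page, pass each response's `next_page` back as `page` until it is null. The loop below is a sketch that assumes the original query parameters are repeated on each request and that the cursor contains no escaped quotes; the function name `fetch_all_skills` is hypothetical.

```bash
# Hypothetical helper: print every page of skill usage for one day.
# $1: UTC day in YYYY-MM-DD format
fetch_all_skills() {
  day=$1
  page=''
  while :; do
    # Assumption: `date` is resent with every page; `page` is added only once set.
    body=$(curl -sS --fail -G https://api.anthropic.com/v1/organizations/analytics/skills \
        -H 'anthropic-version: 2026-10-21' \
        -H "Authorization: Bearer $ANTHROPIC_API_KEY" \
        -d "date=$day" \
        ${page:+--data-urlencode "page=$page"}) || return 1
    printf '%s\n' "$body"

    # Extract a string cursor; a null next_page does not match and leaves it empty.
    # Assumption: the cursor contains no escaped quotes.
    page=$(printf '%s\n' "$body" |
        sed -n 's/.*"next_page"[[:space:]]*:[[:space:]]*"\([^"]*\)".*/\1/p')
    [ -n "$page" ] || break
  done
}
```

The `sed` extraction keeps the sketch free of extra dependencies; where `jq` is installed, `jq -r '.next_page // empty'` is a more robust way to read the cursor.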

## Organization › Analytics › Artifacts

### Get Artifact Activity

**GET** `/v1/organizations/analytics/artifacts`

Get artifact-creation activity for a given day, broken out by MIME type.

Returns the full (`artifact_type`, `is_shared`) cube for the organization;
`next_page` is null except for grouped queries, which paginate. The cube
can be broken out per product, per member, or per RBAC group via
`group_by[]`, and scoped via `filter[]`. Requires an API key with the
`read:analytics` scope.

#### Query parameters

- `date: string`

  UTC date in YYYY-MM-DD format. The day to get artifact activity for. Data is typically available with a 1-day lag (varies by query; the error for a too-recent date names the latest available day) and may be revised by a few percent over the following days. No earlier than 2026-01-01.

  format: date

- `"filter[]": optional array of string`

  Filters as `dimension:value`, e.g. `filter[]=rbac_group_id:{id}`. Repeat the parameter to combine filters: entries for the same dimension are ORed, and entries for different dimensions are ANDed. Supported dimensions on this endpoint: `artifact_type`, `is_shared`, `product`, `rbac_group_id`, `user_id`. An unsupported dimension returns 400. At most 100 entries.

  Value forms: `artifact_type` is a canonical artifact MIME type (e.g. `text/markdown`) or `other`; `is_shared` is `true` or `false`; `product` is `chat_cowork_unified`, `chat`, `claude_code`, or `cowork` (the surfaces that create artifacts; `chat_cowork_unified` is accepted only where Chat and Cowork unified is available); `rbac_group_id` takes the tagged ID (`rbac_group_...`, as emitted in responses and by the spend-limits API) or a bare group UUID, and matches users who held the group at any point during each covered UTC day (time-of-usage attribution); `user_id` takes a tagged user ID (`user_...`), as emitted in responses.

  maxItems: 100

- `"group_by[]": optional array of BetaAnalyticsArtifactGroupBy`

  Dimensions to break results out by: `product`, `user_id` and/or `rbac_group_id`. The ungrouped artifact-type cube is finite and returned in full; grouped queries multiply the cube and paginate via `next_page`. `product` takes the values `chat_cowork_unified`, `chat`, `claude_code`, or `cowork` (the surfaces that create artifacts). `rbac_group_id` attributes a user to every group they held at any point during the requested UTC day, so grouped rows are not an exclusive partition. At most 100 entries.

  maxItems: 100

  - `"product"`

  - `"rbac_group_id"`

  - `"user_id"`

- `limit: optional number`

  Maximum rows to return (1-1000, default 100). The ungrouped artifact-type cube is finite and returned in full; `limit` is the page size only when `group_by[]` multiplies the cube.

  minimum: 1, maximum: 1000

- `page: optional string`

  Opaque cursor from a previous response's `next_page` field. Only valid with `group_by[]`, because the ungrouped cube is never paginated.
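
To illustrate why `rbac_group_id` rows are not an exclusive partition, the sketch below counts users both ways over made-up memberships. The user and group IDs are hypothetical, and this is a local illustration rather than the service's own aggregation logic.

```bash
# Hypothetical data: one "user group" pair per group held during a single UTC day.
memberships='user_a rbac_group_1
user_a rbac_group_2
user_b rbac_group_2'

# Grouped view: a user counts once in every group they held.
grouped_sum=$(printf '%s\n' "$memberships" | awk '!seen[$1, $2]++ { n++ } END { print n }')

# Org-level view: each user counts once.
org_distinct=$(printf '%s\n' "$memberships" | awk '!seen[$1]++ { n++ } END { print n }')

echo "grouped sum: $grouped_sum, org distinct: $org_distinct"
# prints: grouped sum: 3, org distinct: 2
```

Because `user_a` held two groups, the grouped rows add up to more than the org-level count.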

#### Headers

- `"anthropic-version": optional string`

  The version of the Claude API you want to use.

  Read more about versioning and our version history [here](https://platform.claude.com/docs/en/api/versioning?sdk=http).

#### Returns

- `data: array of BetaAnalyticsArtifactActivity`

  - `artifact_type: string`

    Canonical artifact MIME type (e.g. `text/markdown`, `application/vnd.ant.react`, `image/svg+xml`), or `other`. Claude Code and Cowork artifacts report as `text/html`.

  - `artifacts_created_count: number`

    Number of artifacts created in this bucket on the requested day.

  - `distinct_user_count: number`

    Number of distinct users who created artifacts in this bucket on the requested day.

  - `is_shared: boolean`

    Whether the artifacts in this bucket have ever been shared (a Claude Code / Cowork artifact is shared once anyone beyond its creator may open it: named members, the whole organization, or anyone with the link).

  - `published_artifacts_created_count: number`

    Number of artifacts created in this bucket that have been published (for Claude Code / Cowork artifacts: open to anyone with the link); never exceeds `artifacts_created_count`.

  - `product: optional string or null`

    Product that produced this row's activity: one of `chat`, `claude_code`, `cowork`, `office_agent`, or `chat_cowork_unified` (Chat and Cowork unified). These are the canonical Cost & Usage product names; an `office_agent` row's per-surface breakdown is in its `office_metrics`. On `/plugins` only `cowork`, `claude_code` and `chat_cowork_unified` occur (the only surfaces with plugin attribution); on `/artifacts` only `chat`, `claude_code`, `cowork` and `chat_cowork_unified` occur (the surfaces that create artifacts); `/apps/chat/projects` does not support the product dimension (a `product` entry in `group_by[]` or `filter[]` there is rejected). Present only when the request grouped by `product`.

  - `rbac_group_id: optional string or null`

    Tagged RBAC group identifier (`rbac_group_...`), matching the spend-limits API spelling. Present only when the request grouped by `rbac_group_id`.

  - `rbac_group_name: optional string or null`

    Resolved RBAC group display name, alongside `rbac_group_id` when name resolution is available. Null if the group has been deleted or its name could not be resolved; `rbac_group_id` remains the stable key.

  - `user_id: optional string or null`

    Tagged user identifier (e.g. `user_...`). Present only when the request grouped by `user_id`.

- `next_page: string or null`

  Cursor for the next page of a grouped query; always null for the ungrouped artifact-type cube, which is returned in full.

#### Example

```bash
curl -G https://api.anthropic.com/v1/organizations/analytics/artifacts \
    -H 'anthropic-version: 2026-10-21' \
    -H "Authorization: Bearer $ANTHROPIC_API_KEY" \
    -d 'date=2026-09-01'
```

##### Response (200)

```json
{
  "data": [
    {
      "artifact_type": "artifact_type",
      "artifacts_created_count": 0,
      "distinct_user_count": 0,
      "is_shared": true,
      "published_artifacts_created_count": 0,
      "product": "product",
      "rbac_group_id": "rbac_group_id",
      "rbac_group_name": "rbac_group_name",
      "user_id": "user_id"
    }
  ],
  "next_page": "next_page"
}
```
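
A grouped, filtered variant might look like the following sketch, which narrows the cube to shared Markdown artifacts and breaks it out per member. The function name `shared_markdown_by_user` and the page size of 500 are illustrative assumptions.

```bash
# Hypothetical helper: shared text/markdown artifacts per member on one day.
# $1: UTC day in YYYY-MM-DD format
shared_markdown_by_user() {
  # The filters are on different dimensions, so they are ANDed.
  # `limit` acts as a page size because group_by[] is set (500 is an arbitrary choice).
  curl -G https://api.anthropic.com/v1/organizations/analytics/artifacts \
      -H 'anthropic-version: 2026-10-21' \
      -H "Authorization: Bearer $ANTHROPIC_API_KEY" \
      -d "date=$1" \
      -d 'group_by[]=user_id' \
      --data-urlencode 'filter[]=artifact_type:text/markdown' \
      -d 'filter[]=is_shared:true' \
      -d 'limit=500'
}
```

Unlike the ungrouped cube, this response can return a non-null `next_page`.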

## Organization › Analytics › Usage

### Get Token Usage By Dimension

**GET** `/v1/organizations/analytics/usage`

Get token usage across a date range, broken out by dimension.

Returns one row per combination of the requested `group_by[]`
dimensions (and time bucket, when `time_bucket_width` is set) that has
usage in the range, ranked by the `order_by` metric or ordered by time
bucket; every combination is returned across pages. With no `group_by[]`
and no `time_bucket_width`, a single row aggregates the whole range.
Includes all usage, whether or not it is attributable to a seat user.
Requires an API key with the `read:analytics` scope, or an Admin API key.
This endpoint is in beta and is not available to organizations with HIPAA
readiness enabled: their API requests return a 400 error. A parent
organization's report across its child organizations leaves out the child
organizations that have HIPAA readiness enabled. If the parent has child
organizations and all of them have HIPAA readiness enabled, the request
returns a 400 error.
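
As a minimal sketch of a grouped query, the following compares usage authenticated by one API key with usage that no key authenticated. The function name `usage_for_key` is hypothetical, and the key ID is supplied by the caller.

```bash
# Hypothetical helper: token usage for one API key plus usage with no key.
# $1: starting_at (inclusive), $2: ending_at (exclusive), both RFC 3339
# $3: tagged API key ID (apikey_...)
usage_for_key() {
  # Timestamps are URL-encoded so a "+" in a UTC offset survives the query string.
  # The empty api_key_ids[] entry also matches usage that no key authenticated.
  curl -G https://api.anthropic.com/v1/organizations/analytics/usage \
      -H 'anthropic-version: 2026-10-21' \
      -H 'anthropic-beta: analytics-usage-cost-2026-08-24' \
      -H "Authorization: Bearer $ANTHROPIC_API_KEY" \
      --data-urlencode "starting_at=$1" \
      --data-urlencode "ending_at=$2" \
      --data-urlencode "api_key_ids[]=$3" \
      -d 'api_key_ids[]=' \
      -d 'group_by[]=api_key_id'
}
```

Usage without a key should appear on a row whose `api_key_id` is null. Keep the two timestamps no more than 31 days apart.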

#### Query parameters

- `starting_at: string`

  Start of range, inclusive, as an RFC 3339 timestamp with a time zone offset. Must be no earlier than 2026-01-01T00:00:00Z and, on the first page, on a UTC day no more than 456 days before the current UTC day.

  format: date-time

- `"actor_ids[]": optional array of string`

  Filter to usage attributed to specific identities, by tagged ID: a `user_...`, `svac_...` (service account), or `apikey_...` ID. An `apikey_` entry matches only usage attributed to the key itself, not usage on that key attributed to a user or service account (use `api_key_ids[]` for every request a key authenticated). Federated identities have no tagged ID; select them with `actor_types[]`. Use `group_by[]=actor` to break out per-identity values.

  maxItems: 100

- `"actor_types[]": optional array of BetaAnalyticsActorType`

  Filter to usage attributed to specific kinds of identity. Use `group_by[]=actor_type` to break out per-kind values.

  maxItems: 100

  - `"api_actor"`

  - `"federated_actor"`

  - `"service_account_actor"`

  - `"user_actor"`

- `"agent_ids[]": optional array of string`

  Filter to usage incurred by sessions of specific Claude Managed Agents agents. Use `group_by[]=agent_id` to break out per-agent values.

  maxItems: 100

- `"api_key_ids[]": optional array of string`

  Filter to usage authenticated by specific API keys, by tagged API key ID (`apikey_...`), whichever identity the usage is attributed to. Include an empty entry (`api_key_ids[]=`) to also match usage that no API key authenticated. Use `group_by[]=api_key_id` to break out per-key values; usage without a key has a null `api_key_id`.

  maxItems: 100

- `"claude_project_ids[]": optional array of string`

  Filter to usage in specific claude.ai Projects, by Project ID (for example `claude_proj_...` or `chan_...`), matched exactly. Usage outside a Project never matches. Use `group_by[]=claude_project_id` to break out per-Project values.

  maxItems: 100

- `"claude_tag_categories[]": optional array of BetaAnalyticsClaudeTagCategory`

  Filter to Claude Tag (Claude in Slack) usage in specific spend categories. Usage with no category never matches. Use `group_by[]=claude_tag_category` to break out per-category values.

  maxItems: 100

  - `"dm"`

  - `"engaged"`

  - `"monitoring"`

  - `"proactive"`

  - `"scheduled"`

- `"claude_tag_user_ids[]": optional array of string`

  Filter to Claude Tag (Claude in Slack) usage attributed to specific Slack users, by Slack user ID (for example `U0123ABCDEF`), not claude.ai user ID. Usage that is not Claude Tag, and Claude Tag usage not attributed to a single user, never matches. Use `group_by[]=claude_tag_user_id` to break out per-user values.

  maxItems: 100

- `"context_windows[]": optional array of BetaAnalyticsContextWindow`

  Filter to specific context-window pricing tiers. Use `group_by[]=context_window` to break out per-tier values.

  maxItems: 100

  - `"0-200k"`

  - `"200k-1M"`

- `"deployment_ids[]": optional array of string`

  Filter to usage incurred by Claude Managed Agents sessions that specific deployments started. Use `group_by[]=deployment_id` to break out per-deployment values.

  maxItems: 100

- `ending_at: optional string`

  End of the range (exclusive). Required when `time_bucket_width` is set; otherwise, defaults to the earlier of now and `starting_at` plus 31 days. The range may span at most 31 days. When `group_by[]` includes `claude_project_id` or a tag, the limit can be lower and `ending_at` can be required: see the `claude_project_id` row field and `group_by[]`. A `starting_at` or `ending_at` in the last second of a minute, such as 23:59:59, counts as the start of the next minute.

  format: date-time

- `"environment_ids[]": optional array of string`

  Filter to usage incurred by Claude Managed Agents sessions that ran in specific environments. Use `group_by[]=environment_id` to break out per-environment values.

  maxItems: 100

- `exclude_deleted_users: optional boolean`

  If true, omit rows whose `actor` is a `user_actor` with `deleted: true`. Requires `group_by[]=actor`. Rows for other actor types, and rows whose `actor` is null, are always kept. A page may contain fewer than `limit` rows; use `has_more` and `next_page` to paginate as usual.

  default: false

- `"group_by[]": optional array of BetaAnalyticsUsageGroupBy or string`

  Dimensions to break usage out by (at most 5). The response has one row per combination of their values with usage in the range (and per time bucket, when `time_bucket_width` is set). Every combination is returned across pages; the result is not capped to a top set. When both `group_by[]` and `time_bucket_width` are omitted, a single row aggregates the whole range.

  You can also group by up to 5 claude.ai Project tags, written as `tags.claude_project[<key>]` (for example `tags.claude_project[cost_code]`); these don't count toward the 5 dimensions. `tags.claude_apps[<key>]` tags work the same way, and the two kinds share the limit of 5 tags. With `time_bucket_width` set to `1h` or `1m`, `group_by[]` accepts only 1 tag.

  A `tags.claude_apps[<key>]` tag shows the chat's or session's value for usage with no `claude_project_id`, and the Project's value otherwise (null if the Project has no value for the key). A value set on a chat or session while it's in that Project may or may not count.

  Grouping by a tag is subject to the date-range limits given on the `claude_project_id` row field, and cannot be combined with `group_by[]=rbac_group_id` or the `rbac_group_ids[]` filter. For those date-range limits, one `tags.claude_apps[<key>]` key counts as grouping by Project. Combined with `claude_project_id`, it requires daily buckets or none. Combined with a Project tag or another `tags.claude_apps[<key>]` key, it counts as another dimension for those limits, though not toward the 5 dimensions.

  A request that groups by a tag returns a 400 error when it uses a parent organization's API key or when the organization can't use these tags.

  maxItems: 100

  - `BetaAnalyticsUsageGroupBy = "actor" or "actor_type" or "agent_id" or 18 more`

    - `"actor"`

    - `"actor_type"`

    - `"agent_id"`

    - `"api_key_id"`

    - `"claude_project_id"`

    - `"claude_tag_category"`

    - `"claude_tag_user_id"`

    - `"context_window"`

    - `"deployment_id"`

    - `"environment_id"`

    - `"inference_geo"`

    - `"model"`

    - `"organization_id"`

    - `"product"`

    - `"rbac_group_id"`

    - `"service_tier"`

    - `"session_id"`

    - `"slack_channel_id"`

    - `"speed"`

    - `"user_profile_id"`

    - `"workspace_id"`

  - `string`

- `"inference_geos[]": optional array of BetaAnalyticsInferenceGeoFilter`

  Filter to specific inference regions. `not_available` matches rows where the region is unset. Use `group_by[]=inference_geo` to break out per-region values.

  maxItems: 100

  - `"global"`

  - `"not_available"`

  - `"us"`

- `limit: optional number`

  Number of rows per page (1-1000, default 20). Rows split out by `cost_type` or `token_type` (cost endpoint only) do not count toward this limit, so `data` can contain more than `limit` rows.

  default: 20, minimum: 1, maximum: 1000

- `"models[]": optional array of string`

  Models to include. Defaults to all models. Use `group_by[]=model` to break out per-model values.

  maxItems: 100

- `order: optional BetaAnalyticsUsageCostSortOrder`

  Sort direction of the `order_by` metric, or of the time buckets when `order_by` is `time` and `time_bucket_width` is set. Defaults to `desc`.

  - `"asc"`

  - `"desc"`

- `order_by: optional BetaAnalyticsUsageOrderBy`

  Row order. A metric ranks rows by that metric in the `order` direction. `time` orders rows by time bucket in the `order` direction (newest first by default) and, within a bucket, by `total_tokens`, highest first. `time` takes effect only with `time_bucket_width`; without it, `time` is the same as `total_tokens`. Defaults to `total_tokens`.

  - `"output_tokens"`

  - `"requests"`

  - `"time"`

  - `"total_tokens"`

  - `"uncached_input_tokens"`

- `"organization_ids[]": optional array of string`

  Filter a parent organization's report to specific child organizations, by organization UUID or `org_` ID; an ID that is not one of its child organizations matches nothing. The report leaves out child organizations with HIPAA readiness enabled, and naming one returns a 400 error. Requires an API key created at the parent organization level. Use `group_by[]=organization_id` to break out per-organization values.

  maxItems: 100

- `page: optional string`

  Opaque cursor from a previous response's `next_page` field.

- `"products[]": optional array of BetaAnalyticsUsageCostProductFilter`

  Product surfaces to include. Defaults to all products.

  maxItems: 100

  - `"chat"`

  - `"chat_cowork_unified"`

  - `"claude_code"`

  - `"claude_console"`

  - `"claude_design"`

  - `"claude_in_chrome"`

  - `"claude_meetings"`

  - `"claude_tag"`

  - `"cowork"`

  - `"managed_agents_api"`

  - `"message_batches_api"`

  - `"messages_api"`

  - `"office_agent"`

  - `"science"`

- `"rbac_group_ids[]": optional array of string`

  Filter to usage attributed to specific RBAC groups. Accepts tagged RBAC group IDs (`rbac_group_...`) or bare group UUIDs. A row matches when the user belonged to any of the listed groups on the (UTC) day the usage occurred; usage with no group attribution never matches.

  maxItems: 100

- `"service_tiers[]": optional array of BetaAnalyticsServiceTier`

  Filter to specific service tiers. Use `group_by[]=service_tier` to break out per-tier values.

  maxItems: 100

  - `"batch"`

  - `"flex"`

  - `"flex_discount"`

  - `"priority"`

  - `"priority_on_demand"`

  - `"standard"`

- `"session_ids[]": optional array of string`

  Filter to usage incurred by specific Claude Managed Agents sessions, by tagged session ID (`sesn_...`). Use `group_by[]=session_id` to break out per-session values.

  maxItems: 100

- `"slack_channel_ids[]": optional array of string`

  Filter to usage originating from specific Slack channels. Use `group_by[]=slack_channel_id` to break out per-channel values.

  maxItems: 100

- `"speeds[]": optional array of BetaAnalyticsSpeed`

  Filter to fast or standard inference mode. Use `group_by[]=speed` to break out per-mode values.

  maxItems: 100

  - `"fast"`

  - `"standard"`

- `tags: optional object`

  Filter by tag value. `tags[claude_project][cost_code][]=CC4410` matches the tags of the claude.ai Project the usage ran in. `tags[claude_apps][cost_code][]=CC4410` matches the value that `tags.claude_apps[cost_code]` shows in `group_by[]`.

  Values for one key combine with OR, and different keys combine with AND. An empty value matches usage with no value for that key. A request may include at most 20 values across all keys. Filter keys and values are part of the URL, so they can appear in request logs. A request with this filter returns a 400 error when it uses a parent organization's API key or when the organization can't use these tags.

  - `claude_apps: optional map[array of string]`

  - `claude_project: optional map[array of string]`

- `time_bucket_width: optional BetaAnalyticsTimeBucketWidth`

  Time-bucket granularity. When set, rows are returned per time bucket (one row per bucket and dimension combination with usage), each row's `starting_at` and `ending_at` are that bucket's bounds, and each per-bucket row counts toward `limit`. `ending_at` is required when `time_bucket_width` is set. With `time_bucket_width="1m"`, the range may span at most 24 hours, or 6 hours when `group_by[]` includes `claude_project_id` or a tag. When omitted, each row aggregates the requested range, with `starting_at` and `ending_at` each rounded down to the hour.

  - `"1d"`

  - `"1h"`

  - `"1m"`

- `"user_profile_ids[]": optional array of string`

  Filter to usage attributed to specific user profiles, by tagged user profile ID (`uprof_...`). Use `group_by[]=user_profile_id` to break out per-profile values.

  maxItems: 100

- `"workspace_ids[]": optional array of string`

  Filter to usage in specific workspaces, by tagged workspace ID (`wrkspc_...`). Use `group_by[]=workspace_id` to break out per-workspace values.

  maxItems: 100
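
The maximum date range depends on both `time_bucket_width` and `group_by[]`. The sketch below collects those limits into one lookup that could be used to check a range before sending a request. The function name and the grouping labels (`other`, `project_only`, `project_plus`) are hypothetical, the 31-day value for Project-only grouping with daily or no buckets is inferred from the general limit, and the extra rules for parent organization keys and `tags.claude_apps[<key>]` are not modeled.

```bash
# Hypothetical helper: print the maximum range, in hours, for a request.
#   $1: time_bucket_width (1m, 1h, 1d, or none)
#   $2: hypothetical grouping label
#       other        - no claude_project_id and no tag in group_by[]
#       project_only - only claude_project_id and/or Project tags
#       project_plus - claude_project_id or a Project tag plus another dimension
max_range_hours() {
  case "$2:$1" in
    other:1m) echo 24 ;;
    other:1h | other:1d | other:none) echo $((31 * 24)) ;;
    project_only:1m) echo 6 ;;
    project_only:1h) echo $((3 * 24)) ;;
    # Assumption: the general 31-day limit applies here.
    project_only:1d | project_only:none) echo $((31 * 24)) ;;
    # This grouping also requires ending_at.
    project_plus:1d | project_plus:none) echo $((3 * 24)) ;;
    *) echo "unsupported combination: $1 with $2" >&2; return 1 ;;
  esac
}

max_range_hours 1h project_only  # prints 72
```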

#### Headers

- `"anthropic-version": optional string`

  The version of the Claude API you want to use.

  Read more about versioning and our version history [here](https://platform.claude.com/docs/en/api/versioning?sdk=http).

- `"anthropic-beta": array of AnthropicBeta`

  This endpoint is in beta: requests must send `analytics-usage-cost-2026-08-24` in this header.

  - `string`

  - `"computer-use-2024-10-22"`

  - `"computer-use-2025-01-24"`

  - `"output-128k-2025-02-19"`

  - `"mcp-client-2025-04-04"`

  - `"mcp-client-2025-11-20"`

  - `"dev-full-thinking-2025-05-14"`

  - `"interleaved-thinking-2025-05-14"`

  - `"code-execution-2025-05-22"`

  - `"context-1m-2025-08-07"`

  - `"context-management-2025-06-27"`

  - `"model-context-window-exceeded-2025-08-26"`

  - `"fast-mode-2026-02-01"`

  - `"output-300k-2026-03-24"`

  - `"user-profiles-2026-03-24"`

  - `"user-profiles-2026-08-18"`

  - `"user-profiles-2026-09-04"`

  - `"advisor-tool-2026-03-01"`

  - `"managed-agents-2026-04-01"`

  - `"dreaming-2026-04-21"`

  - `"thinking-token-count-2026-05-13"`

  - `"server-side-fallback-2026-06-01"`

  - `"server-side-fallback-2026-07-01"`

  - `"fallback-credit-2026-06-01"`

  - `"fallback-credit-2026-07-01"`

  - `"agent-memory-2026-07-22"`

  - `"mid-conversation-tool-changes-2026-07-01"`

  - `"compact-2026-01-12"`

  - `"computer-use-2025-11-24"`

  - `"mcp-tunnels-2026-06-22"`

  - `"structured-outputs-2025-11-13"`

  - `"task-budgets-2026-03-13"`

  - `"thinking-display-updates-2026-08-18"`

  - `"mid-conversation-output-config-2026-07-01"`

  - `"thinking-binding-controls-2026-08-01"`

  - `"mid-conversation-system-clear-at-2026-08-21"`

  - `"compact-2026-09-04"`

  - `"inline-tools-2026-09-15"`

  - `"mcp-client-2026-09-15"`

  - `"ce-plugins-2026-09-01"`

  - `"spend-limit-reads-2026-09-26"`

  - `"telemetry-destinations-2026-08-11"`

  - `"webhooks-2026-10-07"`

  - `"admin-user-sign-out-2026-10-08"`

  - `"message-threads-2026-08-12"`

  - `"analytics-usage-cost-2026-08-24"`

  - `"experimental-claude-tag-2026-10-21"`

  - `"admin-ip-allowlist-2026-10-22"`

  - `"ce-claude-code-managed-settings-2026-10-06"`

  - `"ce-connectors-2026-09-16"`

  - `"ce-project-tags-2026-10-09"`

  - `"efs-2026-10-01"`

  - `"google-managed-data-controls-2026-09-01"`

  - `"mcp-client-2026-11-21"`

  - `"platform-efs-attestation-2026-11-05"`

  - `"resumption-2026-10-08"`

  - `"thinking-display-titles-2026-12-01"`

  - `"user-profiles-billing-2026-10-01"`
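
A minimal sketch that combines the required beta header with grouping, filtering, and time buckets follows. The function name is hypothetical, and it assumes that array parameters are sent by repeating the `name[]=value` pair.

```bash
# Hypothetical helper: daily Messages API usage by model and service tier, oldest day first.
# Assumption: array parameters are sent as repeated name[]=value pairs.
daily_usage_by_model() {
  # --data-urlencode escapes timestamp offsets such as +02:00 in the query string.
  curl -sS -G https://api.anthropic.com/v1/organizations/analytics/usage \
      -H 'anthropic-version: 2026-10-21' \
      -H 'anthropic-beta: analytics-usage-cost-2026-08-24' \
      -H "Authorization: Bearer $ANTHROPIC_API_KEY" \
      --data-urlencode "starting_at=$1" \
      --data-urlencode "ending_at=$2" \
      -d 'time_bucket_width=1d' \
      -d 'group_by[]=model' \
      -d 'group_by[]=service_tier' \
      -d 'products[]=messages_api' \
      -d 'order_by=time' \
      -d 'order=asc'
}
```

Call it as `daily_usage_by_model 2026-09-01T00:00:00Z 2026-09-08T00:00:00Z`. The second argument is not optional, because `ending_at` is required whenever `time_bucket_width` is set.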

#### Returns

- `data: array of BetaAnalyticsUsageItem`

  Rows for this page, in the order set by `order_by` and `order`: one per combination of the `group_by[]` dimensions (and per time bucket, when `time_bucket_width` is set) with usage or cost in the range, or a single row when neither is set. Rows split out by `cost_type` or `token_type` (cost endpoint only) stay adjacent and are ranked as one unit.

  - `ending_at: string`

    End of the period this row covers (exclusive), as an RFC 3339 UTC timestamp. When `time_bucket_width` is set, this is the end of the row's time bucket. Otherwise, it is the requested `ending_at` (or, when omitted, the earlier of now and `starting_at` plus 31 days) rounded down to the hour, because without a time bucket the report covers whole hours.

    format: date-time

  - `group: BetaAnalyticsUsageGroup`

    The dimension values this row's usage is broken out by.

    - `actor: BetaAnalyticsActor or null`

      The identity the usage is attributed to, resolved in this order: the user, the service account, the federated (cloud-platform) identity, and then the API key. Populated only when `actor` is in `group_by[]`. Null for usage with no attributable identity, and for usage by users and federated identities when the reader is a member who can see only some workspaces. Distinct identities the server cannot render are also null, each in its own row.

      - `BetaAnalyticsReportUserActor object`

        - `type: "user_actor"`

          Actor type. Always `"user_actor"`.

        - `deleted: boolean`

          True when the account has been deleted, or when the user is no longer a member of the organization or its associated organizations (for example, their membership was removed or they were deprovisioned via your identity provider). `email_address` and `name` follow the rules described on those fields. The `user_id` is still populated for reconciliation.

        - `email_address: string or null`

          The user's current email address, including for most users who are no longer members of the organization. Null when the account has been deleted and for system-minted service accounts. Can also be withheld (null) for a user who is no longer a member.

        - `name: string or null`

          The user's current full name. `"Deleted User"` when the account has been deleted, or when the user is no longer a member and the organization hides removed users' names. Otherwise null when the user has not set one, or when `email_address` is withheld.

        - `user_id: string`

          Tagged user ID.

      - `BetaAnalyticsServiceAccountActor object`

        - `type: "service_account_actor"`

        - `service_account_id: string`

          Tagged service account ID.

      - `BetaAnalyticsFederatedActor object`

        - `type: "federated_actor"`

        - `provider: BetaAnalyticsFederatedActorProvider`

          The trusted provider that asserted the caller's identity.

          - `BetaAnalyticsFederatedActorAWSProvider object`

            - `type: "aws"`

            - `account_id: string`

              The AWS account the organization is bound to.

            - `signed_principal: string`

              The AWS-signed ARN of the IAM principal that made the requests.

          - `BetaAnalyticsFederatedActorAzureProvider object`

            - `type: "azure"`

            - `subscription_id: string`

              The Azure subscription the organization is bound to.

          - `BetaAnalyticsFederatedActorGCPProvider object`

            - `type: "gcp"`

            - `project_number: string`

              The Google Cloud project the organization is bound to.

          - `BetaAnalyticsFederatedActorOIDCProvider object`

            - `type: "oidc"`

            - `issuer: string or null`

              The federation issuer's URL.

        - `subject: string or null`

          The provider's identifier for the caller: on `aws`, the IAM principal ARN (one role is one actor across its sessions); on `gcp`, the caller's IAM principal identifier as Google Cloud reports it, such as `serviceAccount:<email>`, `user:<email>`, or a `principal://...` URI.

      - `BetaAnalyticsAPIActor object`

        - `type: "api_actor"`

        - `api_key_id: string`

          Tagged API key ID.

    - `actor_type: BetaAnalyticsActorType or null`

      Kind of identity the usage is attributed to; matches `actor.type` when `actor` is set. Populated only when `actor_type` is in `group_by[]`.

      - `"api_actor"`

      - `"federated_actor"`

      - `"service_account_actor"`

      - `"user_actor"`

    - `agent_id: string or null`

      Claude Managed Agents agent whose session incurred the usage. Populated only when `agent_id` is in `group_by[]`; null for usage outside a managed session.

    - `api_key_id: string or null`

      API key that authenticated the requests, as a tagged API key ID, whichever identity `actor` resolves to. Populated only when `api_key_id` is in `group_by[]`; null for usage not authenticated by an API key.

    - `claude_project_id: string or null`

      claude.ai Project the usage ran in, as its Project ID (for example `claude_proj_...` or `chan_...`), never the Project name. Available to Claude Enterprise organizations only: if the organization can't use this dimension, a request that groups or filters by it returns a 400 error.

      Null unless `claude_project_id` is in `group_by[]`; also null for usage outside a Project, for products that do not record a Project, for most usage from before Project IDs were captured, and for some usage that had no Project assigned when it ran.

      Grouping by this dimension cannot be combined with `group_by[]=rbac_group_id` or the `rbac_group_ids[]` filter. When grouping only by this dimension, only by Project tags, or by both (on `/cost`, `cost_type` and `token_type` don't count as other dimensions), the date range may span at most 3 days with `time_bucket_width` set to `1h` and at most 6 hours with `1m`. A parent organization's API key can group by this dimension only with daily buckets or none, and can't group by a Project tag.

      Grouping by this dimension or a Project tag together with any other dimension requires daily buckets or none, an `ending_at`, and a date range of at most 3 days. A parent organization's API key can't group that way.

    - `claude_tag_category: BetaAnalyticsClaudeTagCategory or null`

      Claude Tag (Claude in Slack) spend category: `engaged` (a person addressed Claude in a channel or thread), `proactive` (Claude responded without being addressed), `scheduled` (a scheduled routine ran), `monitoring` (Claude watched a channel it was asked to monitor), or `dm` (direct messages with Claude). Populated only when `claude_tag_category` is in `group_by[]`; null for usage that is not Claude Tag. New categories may be added over time.

      - `"dm"`

      - `"engaged"`

      - `"monitoring"`

      - `"proactive"`

      - `"scheduled"`

    - `claude_tag_user_id: string or null`

      Slack user ID (for example `U0123ABCDEF`) of the member the Claude Tag (Claude in Slack) usage is attributed to, not a claude.ai user ID. Populated only when `claude_tag_user_id` is in `group_by[]`; null for usage that is not Claude Tag and for Claude Tag usage that is not attributed to a single user (for example `monitoring`, and `proactive` usage Claude initiated), so per-user rows can sum to less than the Claude Tag total. Cannot be combined with `group_by[]=rbac_group_id` or the `rbac_group_ids[]` filter.

    - `context_window: BetaAnalyticsContextWindow or null`

      Context-window pricing tier of the usage or cost. Null unless `context_window` is in `group_by[]`; it can also be null on grouped rows with no context-window tier, such as code execution.

      - `"0-200k"`

      - `"200k-1M"`

    - `deployment_id: string or null`

      Deployment that started the Claude Managed Agents session. Populated only when `deployment_id` is in `group_by[]`; null for usage outside a managed session and for sessions no deployment started.

    - `environment_id: string or null`

      Claude Managed Agents environment the session ran in. Populated only when `environment_id` is in `group_by[]`; null for usage outside a managed session.

    - `inference_geo: BetaAnalyticsUsageCostInferenceGeo or null`

      Inference region of the usage or cost. Null unless `inference_geo` is in `group_by[]`; it can also be null on grouped rows where the region is not set (the rows that `inference_geos[]=not_available` matches).

      - `"global"`

      - `"us"`

    - `model: string or null`

      Model that produced the usage or cost, as a model name in the form the `models[]` filter accepts (for example, `claude-opus-5-5`). Null unless `model` is in `group_by[]`; it can also be null on grouped rows whose usage or cost is not attributed to a specific model, such as code execution or some flat fees.

    - `organization_id: string or null`

      UUID of the child organization the usage belongs to, on a parent organization's report across its children. Null unless `organization_id` is in `group_by[]`.

    - `product: string or null`

      Product surface that produced the usage or cost. Null unless `product` is in `group_by[]`; it can also be null on grouped rows whose usage cannot be attributed to a known surface. Values include `chat`, `claude_code`, `cowork`, `office_agent`, `claude_in_chrome`, `claude_design`, `claude_tag`, `chat_cowork_unified`, `claude_meetings`, and `science`.

      `claude_tag` is Claude Tag, the Claude product in Slack.

      `chat_cowork_unified` is Chat and Cowork unified (Cowork's features inside claude.ai chat). Chat and Cowork usage by a member who has it turned on is reported under this value instead of `chat` or `cowork`. It is accepted as a filter only where Chat and Cowork unified is available.

      `claude_meetings` is work that Claude Meetings runs for the organization rather than for a user account. Some of that work is reported under `claude_code` instead, including work from before the organization's reports began to show `claude_meetings`. Other Claude Meetings usage, such as Claude using a member's connectors in a meeting, is reported as that member's own usage and not under `claude_meetings`.

      `science` is Claude Science. Use of the Claude Science plugin in chat and Cowork can be reported under `chat`, `cowork`, or `chat_cowork_unified` instead.

      `cc_security_autopatch` is work that Claude Security runs for the organization. Some unattributed usage is reported as `other`.

    - `rbac_group_id: string or null`

      RBAC group (team) the usage is attributed to, as a public tagged `rbac_group_...` ID. The activity resources use the same form for this key, so a team has one ID across resources, and the value can be passed back as an `rbac_group_ids[]` filter value. Populated only when `rbac_group_id` is in `group_by[]`. A user in several groups contributes their full usage to each of those groups' rows, so the named-group rows overlap and their sum can exceed the organization total. A null value marks the single unassigned row: users in no group on that (UTC) day. For the true organization total, run the same query without `group_by[]`.

    - `service_tier: BetaAnalyticsServiceTier or null`

      Service tier the usage was served at. Populated only when `service_tier` is in `group_by[]`; null for usage with no service tier (for example, code execution).

      - `"batch"`

      - `"flex"`

      - `"flex_discount"`

      - `"priority"`

      - `"priority_on_demand"`

      - `"standard"`

    - `session_id: string or null`

      Claude Managed Agents session that incurred the usage. Populated only when `session_id` is in `group_by[]`; null for usage outside a managed session.

    - `slack_channel_id: string or null`

      Slack channel the usage originated from. Populated only when `slack_channel_id` is in `group_by[]`; null for usage outside Slack, for some Claude Tag usage that has no channel recorded, and for usage recorded before channel attribution was enabled.

    - `speed: BetaAnalyticsSpeed or null`

      Inference speed mode of the usage or cost: `fast` or `standard`. Null unless `speed` is in `group_by[]`.

      - `"fast"`

      - `"standard"`

    - `tags: map[map[string]] or null`

      The row's value for each tag in `group_by[]`, under its namespace, as in `{"claude_project": {"cost_code": "CC4410"}}`. Null unless a tag is in `group_by[]`. A value is null for usage with no value for that key. Keys match case-insensitively, so a row's key can differ in case from the key you sent. Under `claude_apps`, a value that isn't one of the key's values appears as `anthropic:unknown:<id>`, where `<id>` is the value's ID, or as `anthropic:unknown` if it has no ID. You can filter on these labels.

    - `user_profile_id: string or null`

      User profile the usage was attributed to, as a tagged `uprof_` ID. Populated only when `user_profile_id` is in `group_by[]`; null for usage that named no profile.

    - `workspace_id: string or null`

      Workspace the usage occurred in, as a tagged workspace ID, including a Claude Platform organization's default workspace. Populated only when `workspace_id` is in `group_by[]`; null for usage in a Claude Enterprise organization's default workspace, which is its only workspace.

  - `starting_at: string`

    Start of the period this row covers (inclusive), as an RFC 3339 UTC timestamp. When `time_bucket_width` is set, this is the start of the row's time bucket. Otherwise, it is the requested `starting_at` rounded down to the hour.

    format: date-time

  - `usage: BetaAnalyticsUsageMetrics`

    Token usage for this row.

    - `cache_creation: BetaCacheCreation`

      Input tokens used for cache creation, broken out by cache lifetime.

      - `ephemeral_1h_input_tokens: number`

        The number of input tokens used to create the 1-hour cache entry.

        default: 0, minimum: 0

      - `ephemeral_5m_input_tokens: number`

        The number of input tokens used to create the 5-minute cache entry.

        default: 0, minimum: 0

    - `cache_read_input_tokens: number`

      The number of input tokens read from the cache.

    - `output_tokens: number`

      The number of output tokens generated.

    - `requests: number or null`

      Number of API requests in this row's scope. For sandbox or code-execution events, this counts execution spans rather than HTTP requests (these rows have `product: null`).

    - `server_tool_use: BetaAnalyticsServerToolUse`

      Server-side tool usage metrics.

      - `web_search_requests: number`

        The number of web search requests made.

    - `total_tokens: number`

      Total token count across all token types. This is the value the default `order_by` (`total_tokens`) sorts on.

    - `uncached_input_tokens: number`

      The number of uncached input tokens processed.

- `data_refreshed_at: string or null`

  RFC 3339 timestamp of the export this response was served from. Null when no export yet covers any part of the requested range, in which case `data` is empty. Data beyond this watermark is incomplete; for stable results, set `ending_at` to this value or earlier.

  Data is typically refreshed every 4 hours. Values can be revised as late events arrive and reconciliation runs, until about 7 days after the end of the calendar month the usage falls in; for example, values for October 1 can change until about November 7.

  format: date-time

- `has_more: boolean`

  Whether another page is available. When true, pass `next_page` as the `page` parameter to fetch it.

- `next_page: string or null`

  Opaque cursor for the next page, or null when `has_more` is false. Pass it as the `page` parameter, keeping the other parameters unchanged. A cursor can expire after the underlying data refreshes; the request then returns HTTP 410 and pagination must restart from the first page.
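
The pagination rules above can be sketched as a loop that follows `next_page` and restarts from the first page on HTTP 410. The function name and the limit of 3 restarts are assumptions for illustration. The `sed` extraction is a simplification that assumes the cursor contains no escaped quotes; a JSON parser is more robust.

```bash
# Hypothetical helper: print the body of every page for a date range.
fetch_all_usage() {
  local page="" pages="" restarts=0 response status body
  while true; do
    # -w appends the HTTP status on its own last line; page is sent only when set.
    response=$(curl -sS -G -w '\n%{http_code}' \
        https://api.anthropic.com/v1/organizations/analytics/usage \
        -H 'anthropic-version: 2026-10-21' \
        -H 'anthropic-beta: analytics-usage-cost-2026-08-24' \
        -H "Authorization: Bearer $ANTHROPIC_API_KEY" \
        --data-urlencode "starting_at=$1" \
        --data-urlencode "ending_at=$2" \
        ${page:+--data-urlencode "page=$page"}) || return 1
    status=$(printf '%s\n' "$response" | tail -n 1)
    body=$(printf '%s\n' "$response" | sed '$d')

    # Expired cursor: discard collected pages and restart (assumed cap: 3 restarts).
    if [ "$status" = "410" ] && [ "$restarts" -lt 3 ]; then
      restarts=$((restarts + 1))
      page=""
      pages=""
      continue
    fi
    if [ "$status" != "200" ]; then
      printf '%s\n' "$body" >&2
      return 1
    fi

    pages="$pages$body
"
    # Simplified extraction: empty when next_page is null.
    page=$(printf '%s\n' "$body" | sed -n 's/.*"next_page": *"\([^"]*\)".*/\1/p')
    [ -n "$page" ] || break
  done
  printf '%s' "$pages"
}
```

Pages are buffered until the loop finishes so that a restart never mixes rows from two different exports.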

#### Errors

Any method can also return the general [HTTP errors](https://platform.claude.com/docs/en/api/errors?sdk=http).

Each code below is the value of `error.details.error_code` in the response body.

- `cmek_key_disabled` (HTTP status 400)

  The workspace's customer-managed encryption key is disabled or revoked. Re-enable the key, then retry.
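
A minimal sketch of branching on `error.details.error_code` follows. The function name, the messages, and the trimmed sample body are hypothetical; a real error response may contain more fields.

```bash
# Hypothetical helper: map an error response body to a suggested action.
explain_error() {
  # Simplified extraction of error.details.error_code from the JSON body.
  case "$(printf '%s\n' "$1" | sed -n 's/.*"error_code": *"\([^"]*\)".*/\1/p')" in
    cmek_key_disabled) echo "Re-enable the customer-managed encryption key, then retry." ;;
    *) echo "See the general HTTP errors documentation." ;;
  esac
}

# Hypothetical, trimmed error body.
explain_error '{"error": {"details": {"error_code": "cmek_key_disabled"}}}'
```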

#### Example

```bash
curl -G https://api.anthropic.com/v1/organizations/analytics/usage \
    -H 'anthropic-version: 2026-10-21' \
    -H 'anthropic-beta: analytics-usage-cost-2026-08-24' \
    -H "Authorization: Bearer $ANTHROPIC_API_KEY" \
    -d 'starting_at=2026-09-01T00:00:00Z'
```

##### Response (200)

```json
{
  "data": [
    {
      "ending_at": "2026-10-01T00:00:00Z",
      "group": {
        "actor": {
          "deleted": false,
          "email_address": "user@example.com",
          "name": "Jane Doe",
          "type": "user_actor",
          "user_id": "user_01WxYzAbCdEfGhJkMnPqRsTu"
        },
        "actor_type": "user_actor",
        "agent_id": "agent_01VHd3EAGJ6PLkP9LM7DDu3f",
        "api_key_id": "apikey_01BcDeFgHjKmNpQrStUvWxYz",
        "claude_project_id": "claude_proj_01Nm7PqRsTuVwXyZaBcDeFgH",
        "claude_tag_category": "dm",
        "claude_tag_user_id": "U0123ABCDEF",
        "context_window": "0-200k",
        "deployment_id": "depl_01JFC6ihzZHtAuyHsaENdJhY",
        "environment_id": "env_017oTjuGedHtjhJauVC5xGJD",
        "inference_geo": "global",
        "model": "claude-opus-5-5",
        "organization_id": "12345678-1234-5678-1234-567812345678",
        "product": "chat",
        "rbac_group_id": "rbac_group_012rppKaSVsmTo6NqRDXQXNF",
        "service_tier": "standard",
        "session_id": "sesn_0187kPDyNCwibNNvfaPEApCJ",
        "slack_channel_id": "C0123ABCDEF",
        "speed": "fast",
        "tags": {
          "foo": {
            "foo": "string"
          }
        },
        "user_profile_id": "uprof_01M33NeYUQK2WV9PpYcsPHLi",
        "workspace_id": "wrkspc_01AbCdEfGhJkLmNpQrStUvWx"
      },
      "starting_at": "2026-09-01T00:00:00Z",
      "usage": {
        "cache_creation": {
          "ephemeral_1h_input_tokens": 0,
          "ephemeral_5m_input_tokens": 0
        },
        "cache_read_input_tokens": 3200000,
        "output_tokens": 891000,
        "requests": 128,
        "server_tool_use": {
          "web_search_requests": 10
        },
        "total_tokens": 5375500,
        "uncached_input_tokens": 1284500
      }
    }
  ],
  "data_refreshed_at": "2026-10-01T04:02:11Z",
  "has_more": true,
  "next_page": "next_page"
}
```
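
As a quick check, the sketch below adds up the token counts from the sample response. It assumes `total_tokens` is the plain sum of the token fields; the sample agrees with that reading, but because both cache-creation counts are 0 it cannot confirm how they are counted.

```bash
# Token counts copied from the sample response.
uncached_input_tokens=1284500
cache_read_input_tokens=3200000
ephemeral_1h_input_tokens=0
ephemeral_5m_input_tokens=0
output_tokens=891000

# Assumption: total_tokens is the sum of all token types.
total_tokens=$((uncached_input_tokens + cache_read_input_tokens + ephemeral_1h_input_tokens + ephemeral_5m_input_tokens + output_tokens))
echo "$total_tokens"  # prints 5375500
```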

#### Example (Claude Platform on AWS)

```bash
curl -G "https://aws-external-anthropic.$AWS_REGION.api.aws/v1/organizations/analytics/usage" \
    -H 'anthropic-version: 2026-10-21' \
    -H 'anthropic-beta: analytics-usage-cost-2026-08-24' \
    --aws-sigv4 "aws:amz:$AWS_REGION:aws-external-anthropic" \
    --user "$AWS_ACCESS_KEY_ID:$AWS_SECRET_ACCESS_KEY" \
    -H "x-amz-security-token: $AWS_SESSION_TOKEN" \
    -H "anthropic-workspace-id: $ANTHROPIC_AWS_WORKSPACE_ID" \
    -d 'starting_at=2026-09-01T00:00:00Z'
```

#### Example (Google Cloud, Anthropic managed)

```bash
curl -G "https://claude.googleapis.com/v1/projects/$ANTHROPIC_GOOGLE_CLOUD_PROJECT/locations/global/claudeOrganization/invoke/v1/organizations/analytics/usage" \
    -H 'anthropic-version: 2026-10-21' \
    -H 'anthropic-beta: analytics-usage-cost-2026-08-24' \
    -H "Authorization: Bearer $(gcloud auth application-default print-access-token)" \
    -d 'starting_at=2026-09-01T00:00:00Z'
```

## Organization › Analytics › Cost

### Get Cost By Dimension

**GET** `/v1/organizations/analytics/cost`

Get cost in USD across a date range, broken out by dimension.

Returns one row per combination of the requested `group_by[]`
dimensions (and time bucket, when `time_bucket_width` is set) that has
cost in the range, ranked by spend or ordered by time bucket; every
combination is returned across pages. With no `group_by[]` and no
`time_bucket_width`, a single row aggregates the whole range. The report
includes all cost, whether or not it is attributable to a seat user.

Requires an API key with the `read:analytics` scope, or an Admin API key.

This endpoint is in beta and is not available to organizations with HIPAA
readiness enabled: their API requests return a 400 error. A parent
organization's report across its child organizations leaves out the child
organizations that have HIPAA readiness enabled. If the parent has child
organizations and all of them have HIPAA readiness enabled, the request
returns a 400 error.
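
A minimal sketch of the two report shapes, a single aggregate row and one row per day and model. The function names and the date range are hypothetical; the URL, headers, and query parameters are the ones documented for this endpoint.

```bash
# Hypothetical wrapper: sends the shared URL and headers, then any extra curl arguments.
cost_report() {
  curl -sS -G https://api.anthropic.com/v1/organizations/analytics/cost \
      -H 'anthropic-version: 2026-10-21' \
      -H 'anthropic-beta: analytics-usage-cost-2026-08-24' \
      -H "Authorization: Bearer $ANTHROPIC_API_KEY" \
      "$@"
}

# No group_by[] and no time_bucket_width: one row for the whole (hypothetical) range.
whole_range_cost() {
  cost_report \
      -d 'starting_at=2026-09-01T00:00:00Z' \
      -d 'ending_at=2026-10-01T00:00:00Z'
}

# One row per (day, model) pair with cost, oldest day first.
daily_cost_by_model() {
  cost_report \
      -d 'starting_at=2026-09-01T00:00:00Z' \
      -d 'ending_at=2026-10-01T00:00:00Z' \
      -d 'time_bucket_width=1d' \
      -d 'group_by[]=model' \
      -d 'order_by=time' \
      -d 'order=asc'
}
```

With `-G`, curl appends each `-d` value to the query string instead of sending a request body.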

#### Query parameters

- `starting_at: string`

  Start of range, inclusive. RFC 3339 tz-aware. Must be no earlier than 2026-01-01T00:00:00Z and, on the first page, on a UTC day no more than 456 days before the current UTC day.

  format: date-time

- `"actor_ids[]": optional array of string`

  Filter to usage attributed to specific identities, by tagged ID: a `user_...`, `svac_...` (service account), or `apikey_...` ID. An `apikey_` entry matches only usage attributed to the key itself, not usage on that key attributed to a user or service account (use `api_key_ids[]` for every request a key authenticated). Federated identities have no tagged ID; select them with `actor_types[]`. Use `group_by[]=actor` to break out per-identity values.

  maxItems: 100

- `"actor_types[]": optional array of BetaAnalyticsActorType`

  Filter to usage attributed to specific kinds of identity. Use `group_by[]=actor_type` to break out per-kind values.

  maxItems: 100

  - `"api_actor"`

  - `"federated_actor"`

  - `"service_account_actor"`

  - `"user_actor"`

- `"agent_ids[]": optional array of string`

  Filter to usage incurred by sessions of specific Claude Managed Agents agents. Use `group_by[]=agent_id` to break out per-agent values.

  maxItems: 100

- `"api_key_ids[]": optional array of string`

  Filter to usage authenticated by specific API keys, by tagged API key ID (`apikey_...`), whichever identity the usage is attributed to. Include an empty entry (`api_key_ids[]=`) to also match usage that no API key authenticated. Use `group_by[]=api_key_id` to break out per-key values; usage without a key has a null `api_key_id`.

  maxItems: 100

- `"claude_project_ids[]": optional array of string`

  Filter to usage in specific claude.ai Projects, by Project ID (for example `claude_proj_...` or `chan_...`), matched exactly. Usage outside a Project never matches. Use `group_by[]=claude_project_id` to break out per-Project values.

  maxItems: 100

- `"claude_tag_categories[]": optional array of BetaAnalyticsClaudeTagCategory`

  Filter to Claude Tag (Claude in Slack) usage in specific spend categories. Usage with no category never matches. Use `group_by[]=claude_tag_category` to break out per-category values.

  maxItems: 100

  - `"dm"`

  - `"engaged"`

  - `"monitoring"`

  - `"proactive"`

  - `"scheduled"`

- `"claude_tag_user_ids[]": optional array of string`

  Filter to Claude Tag (Claude in Slack) usage attributed to specific Slack users, by Slack user ID (for example `U0123ABCDEF`), not claude.ai user ID. Usage that is not Claude Tag, and Claude Tag usage not attributed to a single user, never matches. Use `group_by[]=claude_tag_user_id` to break out per-user values.

  maxItems: 100

- `"context_windows[]": optional array of BetaAnalyticsContextWindow`

  Filter to specific context-window pricing tiers. Use `group_by[]=context_window` to break out per-tier values.

  maxItems: 100

  - `"0-200k"`

  - `"200k-1M"`

- `"deployment_ids[]": optional array of string`

  Filter to usage incurred by Claude Managed Agents sessions that specific deployments started. Use `group_by[]=deployment_id` to break out per-deployment values.

  maxItems: 100

- `ending_at: optional string`

  End of range, exclusive. Required when `time_bucket_width` is set. Without `time_bucket_width`, defaults to the earlier of now and `starting_at` + 31 days. The range may span at most 31 days. With `claude_project_id` or a tag in `group_by[]`, the limit can be lower and `ending_at` can be required: see the `claude_project_id` row field and `group_by[]`. A `starting_at` or `ending_at` in the last second of a minute, such as 23:59:59, counts as the start of the next minute.

  format: date-time

- `"environment_ids[]": optional array of string`

  Filter to usage incurred by Claude Managed Agents sessions that ran in specific environments. Use `group_by[]=environment_id` to break out per-environment values.

  maxItems: 100

- `exclude_deleted_users: optional boolean`

  If true, omit rows whose `actor` is a `user_actor` with `deleted: true`. Requires `group_by[]=actor`. Rows for other actor types, and rows whose `actor` is null, are always kept. A page may contain fewer than `limit` rows; use `has_more` and `next_page` to paginate as usual.

  default: false

- `"group_by[]": optional array of BetaAnalyticsCostGroupBy or string`

  Dimensions to break cost out by (at most 5, not counting `cost_type` and `token_type`). The report has one row per combination of their values with cost in the range (and per time bucket, when `time_bucket_width` is set); every combination is returned across pages rather than a capped top set. When both `group_by[]` and `time_bucket_width` are omitted, a single row aggregates the whole range.

  `cost_type` and `token_type` do not count toward `limit`. `cost_type` returns one row per cost component (tokens, web search, code execution, and `session_usage`, which is Claude Managed Agents session time). `token_type` returns one row per token type, each with `cost_type: "tokens"`. Combining both returns the per-token-type rows plus the web-search, code-execution, and session-usage rows.

  Also takes up to 5 claude.ai Project tags, written as `tags.claude_project[<key>]` (for example, `tags.claude_project[cost_code]`); these don't count toward the 5 dimensions. `tags.claude_apps[<key>]` tags work the same way, and the two kinds share the limit of 5 tags. A `tags.claude_apps[<key>]` tag shows the chat's or session's value for usage with no `claude_project_id`, and the Project's value otherwise. If the Project has no value for the key, the tag's value is null. A value set on a chat or session while it's in that Project may or may not count. With `time_bucket_width` set to `1h` or `1m`, `group_by[]` takes only 1 tag.

  Grouping by a tag has the date-range limits given on the `claude_project_id` row field, and cannot be combined with `group_by[]=rbac_group_id` or the `rbac_group_ids[]` filter. For those date-range limits, one `tags.claude_apps[<key>]` key counts as grouping by Project. Combined with `claude_project_id`, it needs daily buckets or none. Combined with a Project tag or another `tags.claude_apps[<key>]` key, it counts as another dimension for those limits, though not toward the 5 dimensions. With a parent organization's API key, or where the organization can't use these tags, a request that groups by one returns a 400 error.

  maxItems: 100

  - `BetaAnalyticsCostGroupBy = "actor" or "actor_type" or "agent_id" or 20 more`

    - `"actor"`

    - `"actor_type"`

    - `"agent_id"`

    - `"api_key_id"`

    - `"claude_project_id"`

    - `"claude_tag_category"`

    - `"claude_tag_user_id"`

    - `"context_window"`

    - `"cost_type"`

    - `"deployment_id"`

    - `"environment_id"`

    - `"inference_geo"`

    - `"model"`

    - `"organization_id"`

    - `"product"`

    - `"rbac_group_id"`

    - `"service_tier"`

    - `"session_id"`

    - `"slack_channel_id"`

    - `"speed"`

    - `"token_type"`

    - `"user_profile_id"`

    - `"workspace_id"`

  - `string`

- `"inference_geos[]": optional array of BetaAnalyticsInferenceGeoFilter`

  Filter to specific inference regions. `not_available` matches rows where the region is unset. Use `group_by[]=inference_geo` to break out per-region values.

  maxItems: 100

  - `"global"`

  - `"not_available"`

  - `"us"`

- `limit: optional number`

  Number of rows per page (1-1000, default 20). `cost_type`/`token_type` fan-out rows (cost endpoint only) do not count toward this limit, so `data` can exceed it.

  default: 20, minimum: 1, maximum: 1000

- `"models[]": optional array of string`

  Models to include. Defaults to all models. Use `group_by[]=model` to break out per-model values.

  maxItems: 100

- `order: optional BetaAnalyticsUsageCostSortOrder`

  Sort direction of the `order_by` metric, or of the time buckets when `order_by` is `time` and `time_bucket_width` is set. Defaults to `desc`.

  - `"asc"`

  - `"desc"`

- `order_by: optional BetaAnalyticsCostOrderBy`

  Row order. A metric ranks rows by that metric in the `order` direction. `time` orders rows by time bucket in the `order` direction (newest first by default) and, within a bucket, by `amount`, highest first. `time` takes effect only with `time_bucket_width`; without it, `time` is the same as `amount`. Defaults to `amount`.

  - `"amount"`

  - `"list_amount"`

  - `"time"`

- `"organization_ids[]": optional array of string`

  Filter a parent organization's report to specific child organizations, by organization UUID or `org_` ID; an ID that is not one of its child organizations matches nothing. The report leaves out child organizations with HIPAA readiness enabled, and naming one returns a 400 error. Requires an API key created at the parent organization level. Use `group_by[]=organization_id` to break out per-organization values.

  maxItems: 100

- `page: optional string`

  Opaque cursor from a previous response's `next_page` field.

- `"products[]": optional array of BetaAnalyticsUsageCostProductFilter`

  Product surfaces to include. Defaults to all products. Use `group_by[]=product` to break out per-product values.

  maxItems: 100

  - `"chat"`

  - `"chat_cowork_unified"`

  - `"claude_code"`

  - `"claude_console"`

  - `"claude_design"`

  - `"claude_in_chrome"`

  - `"claude_meetings"`

  - `"claude_tag"`

  - `"cowork"`

  - `"managed_agents_api"`

  - `"message_batches_api"`

  - `"messages_api"`

  - `"office_agent"`

  - `"science"`

- `"rbac_group_ids[]": optional array of string`

  Filter to usage attributed to specific RBAC groups. Accepts tagged RBAC group IDs (`rbac_group_...`) or bare group UUIDs. A row matches when the user belonged to any of the listed groups on the UTC day the usage occurred; usage with no group attribution never matches. Use `group_by[]=rbac_group_id` to break out per-group values.

  maxItems: 100

- `"service_tiers[]": optional array of BetaAnalyticsServiceTier`

  Filter to specific service tiers. Use `group_by[]=service_tier` to break out per-tier values.

  maxItems: 100

  - `"batch"`

  - `"flex"`

  - `"flex_discount"`

  - `"priority"`

  - `"priority_on_demand"`

  - `"standard"`

- `"session_ids[]": optional array of string`

  Filter to usage incurred by specific Claude Managed Agents sessions, by tagged session ID (`sesn_...`). Use `group_by[]=session_id` to break out per-session values.

  maxItems: 100

- `"slack_channel_ids[]": optional array of string`

  Filter to usage originating from specific Slack channels. Use `group_by[]=slack_channel_id` to break out per-channel values.

  maxItems: 100

- `"speeds[]": optional array of BetaAnalyticsSpeed`

  Filter to fast or standard inference mode. Use `group_by[]=speed` to break out per-mode values.

  maxItems: 100

  - `"fast"`

  - `"standard"`

- `tags: optional object`

  Filter by tag value. `tags[claude_project][cost_code][]=CC4410` matches the tags of the claude.ai Project the usage ran in. `tags[claude_apps][cost_code][]=CC4410` matches the value that `tags.claude_apps[cost_code]` shows in `group_by[]`. Values for one key combine with OR, and different keys combine with AND. An empty value matches usage with no value for that key. A request may hold at most 20 values across all keys.

  A filter's keys and values are part of the URL, so they can appear in request logs. With a parent organization's API key, or where the organization can't use these tags, a request with this filter returns a 400 error.

  - `claude_apps: optional map[array of string]`

  - `claude_project: optional map[array of string]`

- `time_bucket_width: optional BetaAnalyticsTimeBucketWidth`

  Time-bucket granularity. When set, rows are returned per time bucket (one per bucket and dimension combination with usage) and each row's `starting_at` and `ending_at` are that bucket's bounds; the time bucket counts toward `limit`. `ending_at` is required when `time_bucket_width` is set, and with `time_bucket_width="1m"` the range may span at most 24 hours, or 6 hours when `group_by[]` has `claude_project_id` or a tag. When omitted, each row aggregates the requested range with `starting_at` and `ending_at` each rounded down to the hour.

  - `"1d"`

  - `"1h"`

  - `"1m"`

- `"user_profile_ids[]": optional array of string`

  Filter to usage attributed to specific user profiles, by tagged user profile ID (`uprof_...`). Use `group_by[]=user_profile_id` to break out per-profile values.

  maxItems: 100

- `"workspace_ids[]": optional array of string`

  Filter to usage in specific workspaces, by tagged workspace ID (`wrkspc_...`). Use `group_by[]=workspace_id` to break out per-workspace values.

  maxItems: 100
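
The date-range limits depend on both the bucket width and the grouping. The sketch below encodes them as a client-side lookup and then shows one tag-grouped request that stays within them. Both function names, the `none`/`only`/`mixed` labels, and the dates are hypothetical. The lookup assumes a key that is not a parent organization's and ignores the extra rules for `tags.claude_apps[<key>]`.

```bash
# Hypothetical helper: prints the longest allowed range in hours, or "unsupported".
# $1: time_bucket_width (none, 1d, 1h, 1m)
# $2: Project grouping (hypothetical labels):
#     none  = no claude_project_id and no tag
#     only  = only claude_project_id and/or Project tags
#     mixed = either of those plus another dimension
# Assumption: not a parent organization's key, and no claude_apps tags.
max_range_hours() {
  case "$2:$1" in
    none:1m)             echo 24 ;;
    only:1m)             echo 6 ;;
    only:1h)             echo 72 ;;           # 3 days
    mixed:1h | mixed:1m) echo unsupported ;;  # needs daily buckets or none
    mixed:*)             echo 72 ;;           # 3 days, and ending_at is required
    *)                   echo 744 ;;          # 31 days
  esac
}

# Hypothetical request: daily cost per cost_code value, keeping usage tagged
# CC4410 OR usage with no cost_code (values for one key combine with OR).
daily_cost_by_cost_code() {
  curl -sS -G https://api.anthropic.com/v1/organizations/analytics/cost \
      -H 'anthropic-version: 2026-10-21' \
      -H 'anthropic-beta: analytics-usage-cost-2026-08-24' \
      -H "Authorization: Bearer $ANTHROPIC_API_KEY" \
      -d 'starting_at=2026-09-01T00:00:00Z' \
      -d 'ending_at=2026-10-01T00:00:00Z' \
      -d 'time_bucket_width=1d' \
      --data-urlencode 'group_by[]=tags.claude_project[cost_code]' \
      -d 'tags[claude_project][cost_code][]=CC4410' \
      -d 'tags[claude_project][cost_code][]='
}

max_range_hours 1d only   # prints 744
```

The request spans 30 days with daily buckets and groups only by a Project tag, so it falls under the 31-day limit.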

#### Headers

- `"anthropic-version": optional string`

  The version of the Claude API you want to use.

  Read more about versioning and our version history [here](https://platform.claude.com/docs/en/api/versioning?sdk=http).

- `"anthropic-beta": array of AnthropicBeta`

  This endpoint is in beta: requests must send `analytics-usage-cost-2026-08-24` in this header.

  - `string`

  - `"computer-use-2024-10-22"`

  - `"computer-use-2025-01-24"`

  - `"output-128k-2025-02-19"`

  - `"mcp-client-2025-04-04"`

  - `"mcp-client-2025-11-20"`

  - `"dev-full-thinking-2025-05-14"`

  - `"interleaved-thinking-2025-05-14"`

  - `"code-execution-2025-05-22"`

  - `"context-1m-2025-08-07"`

  - `"context-management-2025-06-27"`

  - `"model-context-window-exceeded-2025-08-26"`

  - `"fast-mode-2026-02-01"`

  - `"output-300k-2026-03-24"`

  - `"user-profiles-2026-03-24"`

  - `"user-profiles-2026-08-18"`

  - `"user-profiles-2026-09-04"`

  - `"advisor-tool-2026-03-01"`

  - `"managed-agents-2026-04-01"`

  - `"dreaming-2026-04-21"`

  - `"thinking-token-count-2026-05-13"`

  - `"server-side-fallback-2026-06-01"`

  - `"server-side-fallback-2026-07-01"`

  - `"fallback-credit-2026-06-01"`

  - `"fallback-credit-2026-07-01"`

  - `"agent-memory-2026-07-22"`

  - `"mid-conversation-tool-changes-2026-07-01"`

  - `"compact-2026-01-12"`

  - `"computer-use-2025-11-24"`

  - `"mcp-tunnels-2026-06-22"`

  - `"structured-outputs-2025-11-13"`

  - `"task-budgets-2026-03-13"`

  - `"thinking-display-updates-2026-08-18"`

  - `"mid-conversation-output-config-2026-07-01"`

  - `"thinking-binding-controls-2026-08-01"`

  - `"mid-conversation-system-clear-at-2026-08-21"`

  - `"compact-2026-09-04"`

  - `"inline-tools-2026-09-15"`

  - `"mcp-client-2026-09-15"`

  - `"ce-plugins-2026-09-01"`

  - `"spend-limit-reads-2026-09-26"`

  - `"telemetry-destinations-2026-08-11"`

  - `"webhooks-2026-10-07"`

  - `"admin-user-sign-out-2026-10-08"`

  - `"message-threads-2026-08-12"`

  - `"analytics-usage-cost-2026-08-24"`

  - `"experimental-claude-tag-2026-10-21"`

  - `"admin-ip-allowlist-2026-10-22"`

  - `"ce-claude-code-managed-settings-2026-10-06"`

  - `"ce-connectors-2026-09-16"`

  - `"ce-project-tags-2026-10-09"`

  - `"efs-2026-10-01"`

  - `"google-managed-data-controls-2026-09-01"`

  - `"mcp-client-2026-11-21"`

  - `"platform-efs-attestation-2026-11-05"`

  - `"resumption-2026-10-08"`

  - `"thinking-display-titles-2026-12-01"`

  - `"user-profiles-billing-2026-10-01"`

#### Returns

- `data: array of BetaAnalyticsCostItem`

  Rows for this page, in the order set by `order_by` and `order`: one per combination of the `group_by[]` dimensions (and per time bucket, when `time_bucket_width` is set) with usage or cost in the range, or a single row when neither is set. Rows split out by `cost_type` or `token_type` (cost endpoint only) stay adjacent and are ranked as one unit.

  - `cost: BetaAnalyticsCostMetrics`

    Cost for this row.

    - `amount: string`

      Amount (post-discount, pre-credit) in fractional cents (minor units). For example, `"41280.000000"` is 412.80 USD.

    - `currency: string`

      Currency code for the cost amount. Currently always `"USD"`.

      default: USD

    - `list_amount: string`

      List-price amount (pre-discount) in fractional cents.

    - `requests: number or null`

      Number of API requests in this row's scope. Null when `group_by[]` includes `cost_type` or `token_type`, because the count has no per-component attribution; read it from a response that is not grouped by those dimensions. For sandbox and code-execution events, this counts execution spans rather than HTTP requests (these rows have `product: null`).

  - `ending_at: string`

    End of the period this row covers (exclusive), as an RFC 3339 UTC timestamp: the end of the row's time bucket when a time-bucket width is set; otherwise the requested `ending_at` (or, when omitted, the earlier of now and `starting_at` plus 31 days) rounded down to the hour, because without a time bucket the report covers whole hours.

    format: date-time

  - `group: BetaAnalyticsCostGroup`

    The dimension values this row's cost is broken out by.

    - `actor: BetaAnalyticsActor or null`

      The identity the usage is attributed to: the user if one is attributed, else the service account, else the federated (cloud-platform) identity, else the API key. Populated only when `actor` is in `group_by[]`; null for usage with no attributable identity, and for users' and federated identities' usage when the reader is a member who can see only some workspaces. Identities the server cannot render are also null, with each distinct identity in its own row.

      - `BetaAnalyticsReportUserActor object`

        - `type: "user_actor"`

          Actor type. Always `"user_actor"`.

        - `deleted: boolean`

          True when the account has been deleted, or when the user is no longer a member of the organization or its associated organizations (for example, their membership was removed or they were deprovisioned via your identity provider). `email_address` and `name` follow the rules described on those fields. The `user_id` is still populated for reconciliation.

        - `email_address: string or null`

          The user's current email address, including for most users who are no longer members of the organization. Null when the account has been deleted and for system-minted service accounts. Can also be withheld (null) for a user who is no longer a member.

        - `name: string or null`

          The user's current full name. `"Deleted User"` when the account has been deleted, or when the user is no longer a member and the organization hides removed users' names. Otherwise null when the user has not set one, or when `email_address` is withheld.

        - `user_id: string`

          Tagged user ID.

      - `BetaAnalyticsServiceAccountActor object`

        - `type: "service_account_actor"`

        - `service_account_id: string`

          Tagged service account ID.

      - `BetaAnalyticsFederatedActor object`

        - `type: "federated_actor"`

        - `provider: BetaAnalyticsFederatedActorProvider`

          The trusted provider that asserted the caller's identity.

          - `BetaAnalyticsFederatedActorAWSProvider object`

            - `type: "aws"`

            - `account_id: string`

              The AWS account the organization is bound to.

            - `signed_principal: string`

              The AWS-signed ARN of the IAM principal that made the requests.

          - `BetaAnalyticsFederatedActorAzureProvider object`

            - `type: "azure"`

            - `subscription_id: string`

              The Azure subscription the organization is bound to.

          - `BetaAnalyticsFederatedActorGCPProvider object`

            - `type: "gcp"`

            - `project_number: string`

              The Google Cloud project the organization is bound to.

          - `BetaAnalyticsFederatedActorOIDCProvider object`

            - `type: "oidc"`

            - `issuer: string or null`

              The federation issuer's URL.

        - `subject: string or null`

          The provider's identifier for the caller: on `aws`, the IAM principal ARN (one role is one actor across its sessions); on `gcp`, the caller's IAM principal identifier as Google Cloud reports it, such as `serviceAccount:<email>`, `user:<email>`, or a `principal://...` URI.

      - `BetaAnalyticsAPIActor object`

        - `type: "api_actor"`

        - `api_key_id: string`

          Tagged API key ID.

    - `actor_type: BetaAnalyticsActorType or null`

      Kind of identity the usage is attributed to; matches `actor.type` when `actor` is set. Populated only when `actor_type` is in `group_by[]`.

      - `"api_actor"`

      - `"federated_actor"`

      - `"service_account_actor"`

      - `"user_actor"`

    - `agent_id: string or null`

      Claude Managed Agents agent whose session incurred the usage. Populated only when `agent_id` is in `group_by[]`; null for usage outside a managed session.

    - `api_key_id: string or null`

      API key that authenticated the requests, as a tagged API key ID, whichever identity `actor` resolves to. Populated only when `api_key_id` is in `group_by[]`; null for usage not authenticated by an API key.

    - `claude_project_id: string or null`

      claude.ai Project the usage ran in, as its Project ID (for example `claude_proj_...` or `chan_...`), never the Project name. Claude Enterprise organizations only: where the organization can't use this dimension, a request that groups or filters by it returns a 400 error. Null unless `claude_project_id` is in `group_by[]`; also null for usage outside a Project, for products that do not record a Project, for most usage from before Project IDs were captured, and for some usage that had no Project assigned when it ran. Grouping by it cannot be combined with `group_by[]=rbac_group_id` or the `rbac_group_ids[]` filter.

      When a request groups only by this field, by Project tags, or by both (on `/cost`, `cost_type` and `token_type` don't count as other dimensions), the date range may span at most 3 days with `time_bucket_width` set to `1h` and at most 6 hours with `1m`. A parent organization's API key can group by this field only with daily buckets or none, and can't group by a Project tag.

      Grouping by this field or a Project tag together with any other dimension needs daily buckets or none, an `ending_at`, and a date range of at most 3 days; a parent organization's API key can't group that way.

    - `claude_tag_category: BetaAnalyticsClaudeTagCategory or null`

      Claude Tag (Claude in Slack) spend category: `engaged` (a person addressed Claude in a channel or thread), `proactive` (Claude responded without being addressed), `scheduled` (a scheduled routine ran), `monitoring` (Claude watching a channel it was asked to monitor), or `dm` (direct messages with Claude). Populated only when `claude_tag_category` is in `group_by[]`; null for usage that is not Claude Tag. New categories may be added over time.

      - `"dm"`

      - `"engaged"`

      - `"monitoring"`

      - `"proactive"`

      - `"scheduled"`

    - `claude_tag_user_id: string or null`

      Slack user ID (for example `U0123ABCDEF`) of the member the Claude Tag (Claude in Slack) usage is attributed to, not a claude.ai user ID. Populated only when `claude_tag_user_id` is in `group_by[]`; null for usage that is not Claude Tag and for Claude Tag usage that is not attributed to a single user (for example `monitoring`, and `proactive` usage Claude initiated), so per-user rows can sum to less than the Claude Tag total. Cannot be combined with `group_by[]=rbac_group_id` or the `rbac_group_ids[]` filter.

    - `context_window: BetaAnalyticsContextWindow or null`

      Context-window pricing tier of the usage or cost. Null unless `context_window` is in `group_by[]`; it can also be null on grouped rows with no context-window tier, such as code execution.

      - `"0-200k"`

      - `"200k-1M"`

    - `cost_type: BetaAnalyticsGroupedCostType or null`

      Cost component this row covers; null when the row holds the combined total.

      - `"code_execution"`

      - `"session_usage"`

      - `"tokens"`

      - `"web_search"`

    - `deployment_id: string or null`

      Deployment that started the Claude Managed Agents session. Populated only when `deployment_id` is in `group_by[]`; null for usage outside a managed session and for sessions no deployment started.

    - `environment_id: string or null`

      Claude Managed Agents environment the session ran in. Populated only when `environment_id` is in `group_by[]`; null for usage outside a managed session.

    - `inference_geo: BetaAnalyticsUsageCostInferenceGeo or null`

      Inference region of the usage or cost. Null unless `inference_geo` is in `group_by[]`; it can also be null on grouped rows where the region is not set (the rows that `inference_geos[]=not_available` matches).

      - `"global"`

      - `"us"`

    - `model: string or null`

      Model that produced the usage or cost, as a model name in the form the `models[]` filter accepts (for example, `claude-opus-5-5`). Null unless `model` is in `group_by[]`; it can also be null on grouped rows whose usage or cost is not attributed to a specific model, such as code execution or some flat fees.

    - `organization_id: string or null`

      UUID of the child organization the usage belongs to, on a parent organization's report across its children. Null unless `organization_id` is in `group_by[]`.

    - `product: string or null`

      Product surface that produced the usage or cost. Null unless product is in `group_by[]`; it can also be null on grouped rows whose usage cannot be attributed to a known surface. Values include `chat`, `claude_code`, `cowork`, `office_agent`, `claude_in_chrome`, `claude_design`, `claude_tag`, `chat_cowork_unified`, `claude_meetings`, and `science`. `claude_tag` is Claude Tag, the Claude product in Slack. `chat_cowork_unified` is Chat and Cowork unified, Cowork's features inside claude.ai chat: chat and Cowork usage by a member who has it turned on is reported under this value instead of `chat` or `cowork`. It is accepted as a filter only where Chat and Cowork unified is available. `claude_meetings` is work that Claude Meetings runs for the organization rather than for a user account. Some of that work is reported under `claude_code` instead, including work from before the organization's reports began to show `claude_meetings`. Other Claude Meetings usage, such as Claude using a member's connectors in a meeting, is reported as a member's own usage and not under `claude_meetings`. `science` is Claude Science. Use of the Claude Science plugin in chat and Cowork can be reported under `chat`, `cowork`, or `chat_cowork_unified` instead. `cc_security_autopatch` is work that Claude Security runs for the organization. Some unattributed usage is reported as "other".

    - `rbac_group_id: string or null`

      RBAC group (team) the usage is attributed to, as a tagged `rbac_group_...` ID. The activity resources use the same form for this key, so a team has one ID across resources, and the value can be passed back as an `rbac_group_ids[]` filter. Populated only when `rbac_group_id` is in `group_by[]`. A user in several groups contributes their full usage to each of those groups' rows, so the named-group rows overlap and their sum can exceed the organization total. A null value is the single unassigned row: users in no group on that UTC day. For the true organization total, run the same query without `group_by[]`.

    - `service_tier: BetaAnalyticsServiceTier or null`

      Service tier the usage was served at. Populated only when `service_tier` is in `group_by[]`; null for usage with no service tier (for example, code execution).

      - `"batch"`

      - `"flex"`

      - `"flex_discount"`

      - `"priority"`

      - `"priority_on_demand"`

      - `"standard"`

    - `session_id: string or null`

      Claude Managed Agents session that incurred the usage. Populated only when `session_id` is in `group_by[]`; null for usage outside a managed session.

    - `slack_channel_id: string or null`

      Slack channel the usage originated from. Populated only when `slack_channel_id` is in `group_by[]`; null for usage outside Slack, for some Claude Tag usage that has no channel recorded, and for usage recorded before channel attribution was enabled.

    - `speed: BetaAnalyticsSpeed or null`

      Inference speed mode of the usage or cost: `fast` or `standard`. Null unless `speed` is in `group_by[]`.

      - `"fast"`

      - `"standard"`

    - `tags: map[map[string]] or null`

      The row's value for each tag in `group_by[]`, under its namespace, as in `{"claude_project": {"cost_code": "CC4410"}}`. A value is null for usage with no value for that key. Keys match ignoring case, so a row's key can differ in case from the key you sent. Under `claude_apps`, a value that isn't one of the key's values shows as `anthropic:unknown:<id>`, where `<id>` is the value's ID, or as `anthropic:unknown` if it has no ID. You can filter on these labels. Null unless a tag is in `group_by[]`.

    - `token_type: BetaAnalyticsTokenType or null`

      Token type when `cost_type` is `tokens`; null otherwise.

      - `"cache_creation.ephemeral_1h_input_tokens"`

      - `"cache_creation.ephemeral_5m_input_tokens"`

      - `"cache_read_input_tokens"`

      - `"output_tokens"`

      - `"uncached_input_tokens"`

    - `user_profile_id: string or null`

      User profile the usage was attributed to, as a tagged `uprof_` ID. Populated only when `user_profile_id` is in `group_by[]`; null for usage that named no profile.

    - `workspace_id: string or null`

      Workspace the usage occurred in, as a tagged workspace ID, including a Claude Platform organization's default workspace. Populated only when `workspace_id` is in `group_by[]`; null for usage in a Claude Enterprise organization's default workspace, which is its only workspace.

  - `starting_at: string`

    Start of the period this row covers (inclusive), as an RFC 3339 UTC timestamp: the start of the row's time bucket when a time-bucket width is set, otherwise the requested `starting_at` rounded down to the hour.

    format: date-time

- `data_refreshed_at: string or null`

  RFC 3339 timestamp of the export this response was served from. Null when no export yet covers any part of the requested range, in which case `data` is empty. Data beyond this watermark is incomplete; for stable results, set `ending_at` to this value or earlier. Data is typically refreshed every 4 hours. Values can be revised as late events arrive and reconciliation runs, until about 7 days after the end of the calendar month the usage falls in; for example, values for October 1 can change until about November 7.

  format: date-time

- `has_more: boolean`

  Whether another page is available. When true, pass `next_page` as the `page` parameter to fetch it.

- `next_page: string or null`

  Opaque cursor for the next page, or null when `has_more` is false. Pass it as the `page` parameter, keeping the other parameters unchanged. A cursor can expire after the underlying data refreshes; the request then returns HTTP 410 and pagination must restart from the first page.
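
A minimal sketch of paging through a report, restarting on HTTP 410, and converting the summed `amount` values from cents to dollars. It assumes `jq` is installed; the function names and the cap of three restarts are hypothetical.

```bash
# Hypothetical helper: prints cost.amount for every row on every page.
# Extra arguments are passed to curl unchanged on each request. Assumes jq is installed.
all_amounts() {
  body=$(mktemp)
  rows=$(mktemp)
  page=''
  restarts=0
  while :; do
    status=$(curl -sS -G -o "$body" -w '%{http_code}' \
        https://api.anthropic.com/v1/organizations/analytics/cost \
        -H 'anthropic-version: 2026-10-21' \
        -H 'anthropic-beta: analytics-usage-cost-2026-08-24' \
        -H "Authorization: Bearer $ANTHROPIC_API_KEY" \
        "$@" ${page:+--data-urlencode "page=$page"})
    # Expired cursor: discard collected rows and restart (hypothetical cap of 3).
    if [ "$status" = 410 ] && [ "$restarts" -lt 3 ]; then
      restarts=$((restarts + 1))
      page=''
      : > "$rows"
      continue
    fi
    if [ "$status" != 200 ]; then
      echo "request failed: HTTP $status" >&2
      rm -f "$body" "$rows"
      return 1
    fi
    jq -r '.data[].cost.amount' "$body" >> "$rows"
    # Empty when has_more is false, which ends the loop.
    page=$(jq -r 'if .has_more then .next_page else empty end' "$body")
    [ -n "$page" ] || break
  done
  cat "$rows"
  rm -f "$body" "$rows"
}

# Hypothetical helper: sums fractional cents from stdin and prints dollars.
cents_to_usd() {
  awk '{ cents += $1 } END { printf "%.2f\n", cents / 100 }'
}

echo '41280.000000' | cents_to_usd   # prints 412.80
```

For example, `all_amounts -d 'starting_at=2026-09-01T00:00:00Z' -d 'group_by[]=model' | cents_to_usd` would print the range total. Summing rows this way can overcount when grouping by `rbac_group_id`, because those rows overlap, and `awk` uses floating point, so exact accounting needs decimal arithmetic.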

#### Errors

Any method can also return the general [HTTP errors](https://platform.claude.com/docs/en/api/errors?sdk=http).

Each code below is the value of `error.details.error_code` in the response body.

- `cmek_key_disabled` (HTTP status 400)

  The workspace's customer-managed encryption key is disabled or revoked. Re-enable the key, then retry.
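
One way to act on this code is to branch on the HTTP status together with `error.details.error_code`. In this sketch, the function name `describe_cost_error` and its messages are illustrative, and `sed` is used on the assumption that `error_code` appears only once in the body.

```bash
# describe_cost_error is a hypothetical helper: $1 is the HTTP status, $2 is the response body.
describe_cost_error() {
  local code
  # Extract error.details.error_code; empty when the body has no such field.
  code=$(printf '%s\n' "$2" | sed -n 's/.*"error_code": *"\([^"]*\)".*/\1/p')
  case "$1:$code" in
    400:cmek_key_disabled) echo "Re-enable the customer-managed encryption key, then retry." ;;
    410:*) echo "Cursor expired; restart from the first page." ;;
    # Anything else falls under the general HTTP errors.
    *) echo "HTTP $1${code:+ ($code)}" ;;
  esac
}
```

Because the key must be re-enabled first, an automatic retry loop is unlikely to clear `cmek_key_disabled` on its own.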

#### Example

```bash
curl -G https://api.anthropic.com/v1/organizations/analytics/cost \
    -H 'anthropic-version: 2026-10-21' \
    -H 'anthropic-beta: analytics-usage-cost-2026-08-24' \
    -H "Authorization: Bearer $ANTHROPIC_API_KEY" \
    -d 'starting_at=2026-09-01T00:00:00Z'
```

##### Response (200)

```json
{
  "data": [
    {
      "cost": {
        "amount": "41280.000000",
        "currency": "USD",
        "list_amount": "51600.000000",
        "requests": 128
      },
      "ending_at": "2026-10-01T00:00:00Z",
      "group": {
        "actor": {
          "deleted": false,
          "email_address": "user@example.com",
          "name": "Jane Doe",
          "type": "user_actor",
          "user_id": "user_01WxYzAbCdEfGhJkMnPqRsTu"
        },
        "actor_type": "user_actor",
        "agent_id": "agent_01VHd3EAGJ6PLkP9LM7DDu3f",
        "api_key_id": "apikey_01BcDeFgHjKmNpQrStUvWxYz",
        "claude_project_id": "claude_proj_01Nm7PqRsTuVwXyZaBcDeFgH",
        "claude_tag_category": "dm",
        "claude_tag_user_id": "U0123ABCDEF",
        "context_window": "0-200k",
        "cost_type": "tokens",
        "deployment_id": "depl_01JFC6ihzZHtAuyHsaENdJhY",
        "environment_id": "env_017oTjuGedHtjhJauVC5xGJD",
        "inference_geo": "global",
        "model": "claude-opus-5-5",
        "organization_id": "12345678-1234-5678-1234-567812345678",
        "product": "chat",
        "rbac_group_id": "rbac_group_012rppKaSVsmTo6NqRDXQXNF",
        "service_tier": "standard",
        "session_id": "sesn_0187kPDyNCwibNNvfaPEApCJ",
        "slack_channel_id": "C0123ABCDEF",
        "speed": "fast",
        "tags": {
          "foo": {
            "foo": "string"
          }
        },
        "token_type": "cache_creation.ephemeral_1h_input_tokens",
        "user_profile_id": "uprof_01M33NeYUQK2WV9PpYcsPHLi",
        "workspace_id": "wrkspc_01AbCdEfGhJkLmNpQrStUvWx"
      },
      "starting_at": "2026-09-01T00:00:00Z"
    }
  ],
  "data_refreshed_at": "2026-10-01T04:02:11Z",
  "has_more": true,
  "next_page": "next_page"
}
```
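
The `data_refreshed_at` value in this response can be used to pick a stable `ending_at`, and the revision window can be estimated from the usage date. The sketch below assumes GNU `date`; the function names `stable_ending_at` and `settles_around` are illustrative, and the settle date is only an approximation of "about 7 days after the end of the calendar month".

```bash
# stable_ending_at is a hypothetical helper: prints the earlier of the desired
# ending_at ($1) and data_refreshed_at ($2). Fails when there is no watermark yet.
stable_ending_at() {
  if [ -z "$2" ] || [ "$2" = null ]; then
    return 1
  fi
  if [ "$(date -u -d "$1" +%s)" -le "$(date -u -d "$2" +%s)" ]; then
    echo "$1"
  else
    echo "$2"
  fi
}

# settles_around is a hypothetical helper: 7 days after the last day of the month,
# which is the first day of the next month plus 6 days.
settles_around() {
  date -u -d "$(date -u -d "$1" +%Y-%m-01) +1 month +6 days" +%Y-%m-%d
}

stable_ending_at 2026-10-02T00:00:00Z 2026-10-01T04:02:11Z   # 2026-10-01T04:02:11Z
settles_around 2026-10-01                                    # 2026-11-07
```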

#### Example (Claude Platform on AWS)

```bash
curl -G "https://aws-external-anthropic.$AWS_REGION.api.aws/v1/organizations/analytics/cost" \
    -H 'anthropic-version: 2026-10-21' \
    -H 'anthropic-beta: analytics-usage-cost-2026-08-24' \
    --aws-sigv4 "aws:amz:$AWS_REGION:aws-external-anthropic" \
    --user "$AWS_ACCESS_KEY_ID:$AWS_SECRET_ACCESS_KEY" \
    -H "x-amz-security-token: $AWS_SESSION_TOKEN" \
    -H "anthropic-workspace-id: $ANTHROPIC_AWS_WORKSPACE_ID" \
    -d 'starting_at=2026-09-01T00:00:00Z'
```

#### Example (Google Cloud, Anthropic managed)

```bash
curl -G "https://claude.googleapis.com/v1/projects/$ANTHROPIC_GOOGLE_CLOUD_PROJECT/locations/global/claudeOrganization/invoke/v1/organizations/analytics/cost" \
    -H 'anthropic-version: 2026-10-21' \
    -H 'anthropic-beta: analytics-usage-cost-2026-08-24' \
    -H "Authorization: Bearer $(gcloud auth application-default print-access-token)" \
    -d 'starting_at=2026-09-01T00:00:00Z'
```

## Organization › Analytics › Usage Report

### Get Token Usage Over Time

**GET** `/v1/organizations/analytics/usage_report`

[Legacy] Get token usage over time across a date range.

Returns token usage bucketed by minute, hour, or day, optionally broken down by one or more `group_by[]` dimensions, such as product or model. Available to organizations on a Claude Enterprise plan. Requires an API key with the `read:analytics` scope.

This endpoint is one of the legacy Claude Enterprise usage and cost reports. For new integrations, use [`GET /v1/organizations/analytics/usage`](https://platform.claude.com/docs/en/api/beta/organization/analytics/usage/list?sdk=http) in the Usage and Cost Analytics API instead. To move an existing integration, see [Migrate from the Claude Enterprise usage and cost reports](https://platform.claude.com/docs/en/manage-claude/usage-cost-analytics-api?sdk=http#migrate-from-enterprise-analytics-reports).

#### Query parameters

- `starting_at: string`

  Start of range, inclusive, as a time-zone-aware RFC 3339 timestamp. Must be no earlier than 2026-01-01T00:00:00Z and, on the first page, must fall on a UTC day no more than 456 days before the current UTC day.

  format: date-time

- `bucket_width: optional "1d" or "1h" or "1m"`

  Time-bucket granularity.

  default: 1d

  - `"1d"`

  - `"1h"`

  - `"1m"`

- `"claude_tag_categories[]": optional array of BetaAnalyticsClaudeTagCategory`

  Filter to Claude Tag (Claude in Slack) usage in specific spend categories. Usage with no category never matches. Use `group_by[]=claude_tag_category` to break out per-category values.

  maxItems: 100

  - `"dm"`

  - `"engaged"`

  - `"monitoring"`

  - `"proactive"`

  - `"scheduled"`

- `"claude_tag_user_ids[]": optional array of string`

  Filter to Claude Tag (Claude in Slack) usage attributed to specific Slack users, by Slack user ID (for example `U0123ABCDEF`), not claude.ai user ID. Usage that is not Claude Tag, and Claude Tag usage not attributed to a single user, never matches. Use `group_by[]=claude_tag_user_id` to break out per-user values.

  maxItems: 100

- `"context_windows[]": optional array of BetaAnalyticsContextWindow`

  Filter to specific context-window pricing tiers. Use `group_by[]=context_window` to break out per-tier values.

  maxItems: 100

  - `"0-200k"`

  - `"200k-1M"`

- `ending_at: optional string`

  End of range, exclusive. When omitted, defaults to the earlier of now and `starting_at` + 31 days. The range may span at most 31 days. A `starting_at` or `ending_at` in the last second of a minute, such as 23:59:59, counts as the start of the next minute.

  format: date-time

- `"group_by[]": optional array of "claude_tag_category" or "claude_tag_user_id" or "context_window" or 6 more`

  Dimensions to break each time bucket out by. Defaults to no grouping (one total per bucket). Each bucket reports at most its top 100 groups; a group beyond that cap has no row in that bucket (there is no remainder row), so grouped buckets are not exhaustive when a dimension has more than 100 distinct values.

  maxItems: 100

  - `"claude_tag_category"`

  - `"claude_tag_user_id"`

  - `"context_window"`

  - `"inference_geo"`

  - `"model"`

  - `"product"`

  - `"rbac_group_id"`

  - `"slack_channel_id"`

  - `"speed"`

- `"inference_geos[]": optional array of BetaAnalyticsInferenceGeoFilter`

  Filter to specific inference regions. `not_available` matches rows where the region is unset. Use `group_by[]=inference_geo` to break out per-region values.

  maxItems: 100

  - `"global"`

  - `"not_available"`

  - `"us"`

- `limit: optional number`

  Maximum number of time buckets per page. Defaults and caps vary by `bucket_width` (`1d`: default 7, max 31; `1h`: default 24, max 168; `1m`: default 60, max 256).

  minimum: 1

- `"models[]": optional array of string`

  Models to include. Defaults to all models. Use `group_by[]=model` to break out per-model values.

  maxItems: 100

- `page: optional string`

  Opaque cursor from a previous response's `next_page` field.

- `"products[]": optional array of BetaAnalyticsProductFilter`

  Product surfaces to include. Defaults to all products. Use `group_by[]=product` to break out per-product values.

  maxItems: 100

  - `"chat"`

  - `"chat_cowork_unified"`

  - `"claude-tag"`

  - `"claude_code"`

  - `"claude_design"`

  - `"claude_in_chrome"`

  - `"claude_meetings"`

  - `"cowork"`

  - `"office_agent"`

  - `"science"`

- `"rbac_group_ids[]": optional array of string`

  Filter to usage attributed to specific RBAC groups. Accepts tagged RBAC group IDs (`rbac_group_...`) or bare group UUIDs. A row matches when the user belonged to any of the listed groups on the (UTC) day the usage occurred; usage with no group attribution never matches.

  maxItems: 100

- `"slack_channel_ids[]": optional array of string`

  Filter to usage originating from specific Slack channels. Use `group_by[]=slack_channel_id` to break out per-channel values.

  maxItems: 100

- `"speeds[]": optional array of "fast" or "standard"`

  Filter to fast or standard inference mode. Use `group_by[]=speed` to break out per-mode values.

  maxItems: 100

  - `"fast"`

  - `"standard"`

- `"user_ids[]": optional array of string`

  Filter to specific users by tagged user ID.

  maxItems: 100
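
Because one request may span at most 31 days, a longer period has to be split into consecutive ranges. This is a minimal sketch assuming GNU `date`; the function name `usage_windows` and the sample dates are illustrative.

```bash
# usage_windows is a hypothetical helper: prints "starting_at ending_at" pairs,
# each at most 31 days long, that together cover [$1, $2).
usage_windows() {
  local cur end next
  cur=$(date -u -d "$1" +%s) || return 1
  end=$(date -u -d "$2" +%s) || return 1
  while [ "$cur" -lt "$end" ]; do
    next=$((cur + 31 * 86400))
    # Shorten the last window so it stops at the requested end.
    [ "$next" -le "$end" ] || next=$end
    printf '%s %s\n' \
      "$(date -u -d "@$cur" +%Y-%m-%dT%H:%M:%SZ)" \
      "$(date -u -d "@$next" +%Y-%m-%dT%H:%M:%SZ)"
    cur=$next
  done
}

usage_windows 2026-07-01T00:00:00Z 2026-09-15T00:00:00Z
# 2026-07-01T00:00:00Z 2026-08-01T00:00:00Z
# 2026-08-01T00:00:00Z 2026-09-01T00:00:00Z
# 2026-09-01T00:00:00Z 2026-09-15T00:00:00Z
```

Each window starts exactly where the previous one ends. Since `starting_at` is inclusive and `ending_at` is exclusive, the windows neither overlap nor leave gaps.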

#### Headers

- `"anthropic-version": optional string`

  The version of the Claude API you want to use.

  Read more about versioning and our version history [here](https://platform.claude.com/docs/en/api/versioning?sdk=http).

#### Returns

- `data: array of BetaAnalyticsUsageReportTimeBucket`

  Time buckets for this page, oldest first: one per `bucket_width` interval, including intervals with no data (their `results` list is empty). A page holds at most `limit` buckets.

  - `ending_at: string`

    End of the time bucket (exclusive) in RFC 3339 format.

    format: date-time

  - `results: array of BetaAnalyticsUsageBucketedResult`

    Rows for this time bucket. Empty when the bucket has no data; otherwise a single combined row when `group_by[]` is omitted, or one row per group (subject to the per-bucket group cap described on the `group_by[]` parameter).

    - `cache_creation: BetaCacheCreation`

      Input tokens used for cache creation, broken out by cache duration.

      - `ephemeral_1h_input_tokens: number`

        The number of input tokens used to create the 1-hour cache entry.

        default: 0, minimum: 0

      - `ephemeral_5m_input_tokens: number`

        The number of input tokens used to create the 5-minute cache entry.

        default: 0, minimum: 0

    - `cache_read_input_tokens: number`

      The number of input tokens read from the cache.

    - `claude_tag_category: BetaAnalyticsClaudeTagCategory or null`

      Claude Tag (Claude in Slack) spend category: `engaged` (a person addressed Claude in a channel or thread), `proactive` (Claude responded without being addressed), `scheduled` (a scheduled routine ran), `monitoring` (Claude watched a channel it was asked to monitor), or `dm` (direct messages with Claude). Populated only when `claude_tag_category` is in `group_by[]`; null for usage that is not Claude Tag. New categories may be added over time.

      - `"dm"`

      - `"engaged"`

      - `"monitoring"`

      - `"proactive"`

      - `"scheduled"`

    - `claude_tag_user_id: string or null`

      Slack user ID (for example `U0123ABCDEF`), not claude.ai user ID, of the member the Claude Tag (Claude in Slack) usage is attributed to. Populated only when `claude_tag_user_id` is in `group_by[]`. Null for usage that is not Claude Tag and for Claude Tag usage that is not attributed to a single user (for example, `monitoring` usage and `proactive` usage that Claude initiated), so per-user rows can sum to less than the Claude Tag total. This dimension cannot be combined with `group_by[]=rbac_group_id` or the `rbac_group_ids[]` filter.

    - `context_window: BetaAnalyticsContextWindow or null`

      Context-window pricing tier of the usage or cost. Null unless `context_window` is in `group_by[]`; it can also be null on grouped rows with no context-window tier, such as code execution.

      - `"0-200k"`

      - `"200k-1M"`

    - `inference_geo: "global" or "us" or null`

      Inference region of the usage or cost. Null unless `inference_geo` is in `group_by[]`; it can also be null on grouped rows where the region is not set (the rows that `inference_geos[]=not_available` matches).

      - `"global"`

      - `"us"`

    - `model: string or null`

      Model that produced the usage or cost, as a model name in the form the `models[]` filter accepts (for example, `claude-opus-5-5`). Null unless `model` is in `group_by[]`; it can also be null on grouped rows whose usage or cost is not attributed to a specific model, such as code execution or some flat fees.

    - `output_tokens: number`

      The number of output tokens generated.

    - `product: string or null`

      Product surface that produced the usage or cost. Null unless `product` is in `group_by[]`; it can also be null on grouped rows whose usage cannot be attributed to a known surface. Values include `chat`, `claude_code`, `cowork`, `office_agent`, `claude_in_chrome`, `claude_design`, `claude-tag`, `chat_cowork_unified`, `claude_meetings`, and `science`.

      `claude-tag` is Claude Tag, the Claude product in Slack.

      `chat_cowork_unified` is Chat and Cowork unified, Cowork's features inside claude.ai chat: chat and Cowork usage by a member who has it turned on is reported under this value instead of `chat` or `cowork`. It is accepted as a filter only where Chat and Cowork unified is available.

      `claude_meetings` is work that Claude Meetings runs for the organization rather than for a user account. Some of that work is reported under `claude_code` instead, including work from before the organization's reports began to show `claude_meetings`. Other Claude Meetings usage, such as Claude using a member's connectors in a meeting, is reported as a member's own usage and not under `claude_meetings`.

      `science` is Claude Science. Use of the Claude Science plugin in chat and Cowork can be reported under `chat`, `cowork`, or `chat_cowork_unified` instead.

      `cc_security_autopatch` is work that Claude Security runs for the organization. Some unattributed usage is reported as `other`.

    - `rbac_group_id: string or null`

      RBAC group (team) the usage is attributed to, as a public tagged `rbac_group_...` ID. This is the same form the activity resources use for this key, so a team has one ID across resources and the value can be passed back in the `rbac_group_ids[]` filter. Populated only when `rbac_group_id` is in `group_by[]`. Attribution uses any-membership semantics: a user in several groups contributes their full usage to each of those groups' rows, so the named-group rows overlap and their sum can exceed the organization total. A null value marks the single unassigned row: users in no group on that (UTC) day. For the true organization total, run the same query without `group_by[]`.

    - `requests: number or null`

      Number of API requests in this row's scope. For sandbox and code-execution events, this counts execution spans rather than HTTP requests (these rows appear with `product: null`).

    - `server_tool_use: BetaAnalyticsServerToolUse`

      Server-side tool usage metrics.

      - `web_search_requests: number`

        The number of web search requests made.

    - `slack_channel_id: string or null`

      Slack channel the usage originated from. Populated only when `slack_channel_id` is in `group_by[]`; null for usage outside Slack, for some Claude Tag usage that has no channel recorded, and for usage recorded before channel attribution was enabled.

    - `speed: "fast" or "standard" or null`

      Inference speed mode of the usage or cost: `fast` or `standard`. Null unless `speed` is in `group_by[]`.

      - `"fast"`

      - `"standard"`

    - `uncached_input_tokens: number`

      The number of uncached input tokens processed.

  - `starting_at: string`

    Start of the time bucket (inclusive) in RFC 3339 format.

    format: date-time

- `data_refreshed_at: string or null`

  RFC 3339 timestamp of the newest data refresh this request reads, determined when the first page is served. Later pages return the same value unless the first page returned null. Null when no export yet covers any part of the requested range, in which case every bucket's `results` list is empty. Buckets beyond this watermark are incomplete; for stable results, set `ending_at` to this value or earlier. Data is typically refreshed every 4 hours. Values can be revised as late events arrive and reconciliation runs, until about 7 days after the end of the calendar month the usage falls in; for example, values for October 1 can change until about November 7.

  format: date-time

- `has_more: boolean`

  Whether another page is available. When true, pass `next_page` as the `page` parameter to fetch it.

- `next_page: string or null`

  Opaque cursor for the next page, or null when `has_more` is false. Pass it as the `page` parameter, keeping the other parameters unchanged. A cursor can expire after the underlying data refreshes; the request then returns HTTP 410 and pagination must restart from the first page.

- `organization_id: string`

  ID of the Organization.
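
The any-membership rule for `rbac_group_id` is easier to see with numbers. The sketch below models it locally with made-up users, token counts, and group names (none come from the API); the function name `rbac_totals` is also illustrative.

```bash
# rbac_totals is a hypothetical helper. Input lines: user, tokens, comma-separated groups (may be empty).
rbac_totals() {
  awk '{
    total += $2
    n = split($3, groups, ",")
    # Full usage is added once per group; a user in no group lands once in the unassigned (null) row.
    grouped += (n > 0 ? n : 1) * $2
  }
  END {
    print "sum of grouped rows:", grouped
    print "ungrouped total:", total
  }'
}

# Made-up data: user_a belongs to two groups, user_c to none.
printf '%s\n' 'user_a 100 eng,design' 'user_b 40 eng' 'user_c 10' | rbac_totals
# sum of grouped rows: 250
# ungrouped total: 150
```

The 100 tokens from `user_a` are counted in both of its groups' rows, which is why the organization total should come from a query without `group_by[]`.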

#### Example

```bash
curl -G https://api.anthropic.com/v1/organizations/analytics/usage_report \
    -H 'anthropic-version: 2026-10-21' \
    -H "Authorization: Bearer $ANTHROPIC_API_KEY" \
    -d 'starting_at=2026-09-01T00:00:00Z'
```

##### Response (200)

```json
{
  "data": [
    {
      "ending_at": "2019-12-27T18:11:19.117Z",
      "results": [
        {
          "cache_creation": {
            "ephemeral_1h_input_tokens": 0,
            "ephemeral_5m_input_tokens": 0
          },
          "cache_read_input_tokens": 0,
          "claude_tag_category": "dm",
          "claude_tag_user_id": "U0123ABCDEF",
          "context_window": "0-200k",
          "inference_geo": "global",
          "model": "claude-opus-5-5",
          "output_tokens": 0,
          "product": "chat",
          "rbac_group_id": "rbac_group_012rppKaSVsmTo6NqRDXQXNF",
          "requests": 0,
          "server_tool_use": {
            "web_search_requests": 10
          },
          "slack_channel_id": "C0123ABCDEF",
          "speed": "fast",
          "uncached_input_tokens": 0
        }
      ],
      "starting_at": "2019-12-27T18:11:19.117Z"
    }
  ],
  "data_refreshed_at": "2019-12-27T18:11:19.117Z",
  "has_more": true,
  "next_page": "next_page",
  "organization_id": "org_013FP9SaFPBg7Kw7fetjn6cF"
}
```
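
A request can also combine `bucket_width`, `limit`, and `group_by[]`. This sketch asks for hourly usage split by model and product. The function name `hourly_usage_by_model` is illustrative, and repeating the `group_by[]` key once per value is an assumption about how array parameters are encoded.

```bash
# hourly_usage_by_model is a hypothetical helper: $1 is starting_at, $2 is ending_at.
hourly_usage_by_model() {
  # limit=168 is the maximum page size for 1h buckets.
  # Assumption: array parameters are sent by repeating the key.
  curl -sS -G https://api.anthropic.com/v1/organizations/analytics/usage_report \
      -H 'anthropic-version: 2026-10-21' \
      -H "Authorization: Bearer $ANTHROPIC_API_KEY" \
      --data-urlencode "starting_at=$1" \
      --data-urlencode "ending_at=$2" \
      -d 'bucket_width=1h' \
      -d 'limit=168' \
      -d 'group_by[]=model' \
      -d 'group_by[]=product'
}
```

For example, `hourly_usage_by_model 2026-09-01T00:00:00Z 2026-09-08T00:00:00Z` covers 7 × 24 = 168 buckets, which matches the page limit. `--data-urlencode` keeps a `+` in a time zone offset from being read as a space.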

## Organization › Analytics › User Usage Report

### Get Per-User Token Usage

**GET** `/v1/organizations/analytics/user_usage_report`

[Legacy] Get per-user token usage across a date range.

Returns usage per user, ranked by the chosen token metric; `group_by[]` or `bucket_width` splits a user across several rows. Use this to see which users consume the most tokens.

Only usage attributed to a user account is included, so usage with no user account, such as Code Review usage and Claude Tag usage in Slack channels, is left out. Claude Tag one-to-one direct messages are included, with product `claude-tag`, only for members who have connected a Claude account. To see all usage by product, call `GET /v1/organizations/analytics/usage_report` with `group_by[]=product`.

Available to organizations on a Claude Enterprise plan. Requires an API key with the `read:analytics` scope.

This endpoint is one of the legacy Claude Enterprise usage and cost reports. For new integrations, use [`GET /v1/organizations/analytics/usage`](https://platform.claude.com/docs/en/api/beta/organization/analytics/usage/list?sdk=http) in the Usage and Cost Analytics API instead. To move an existing integration, see [Migrate from the Claude Enterprise usage and cost reports](https://platform.claude.com/docs/en/manage-claude/usage-cost-analytics-api?sdk=http#migrate-from-enterprise-analytics-reports).

#### Query parameters

- `starting_at: string`

  Start of range, inclusive, as a time-zone-aware RFC 3339 timestamp. Must be no earlier than 2026-01-01T00:00:00Z and, on the first page, must fall on a UTC day no more than 456 days before the current UTC day.

  format: date-time

- `bucket_width: optional "1d" or "1h" or "1m"`

  Time-bucket granularity. When set, each row's `starting_at` and `ending_at` are populated and one actor may span several rows (one per time bucket with usage). The time bucket counts toward `limit`, so one page can return multiple rows for the same actor. `ending_at` is required when `bucket_width` is set, and with `bucket_width="1m"` the range may span at most 24 hours. When omitted, each row aggregates the requested range with `starting_at` and `ending_at` each rounded down to the hour.

  - `"1d"`

  - `"1h"`

  - `"1m"`

- `"claude_tag_categories[]": optional array of BetaAnalyticsClaudeTagCategory`

  Filter to Claude Tag (Claude in Slack) usage in specific spend categories. Usage with no category never matches. Use `group_by[]=claude_tag_category` to break out per-category values.

  maxItems: 100

  - `"dm"`

  - `"engaged"`

  - `"monitoring"`

  - `"proactive"`

  - `"scheduled"`

- `"claude_tag_user_ids[]": optional array of string`

  Filter to Claude Tag (Claude in Slack) usage attributed to specific Slack users, by Slack user ID (for example `U0123ABCDEF`), not claude.ai user ID. Usage that is not Claude Tag, and Claude Tag usage not attributed to a single user, never matches. Use `group_by[]=claude_tag_user_id` to break out per-user values.

  maxItems: 100

- `"context_windows[]": optional array of BetaAnalyticsContextWindow`

  Filter to specific context-window pricing tiers. Use `group_by[]=context_window` to break out per-tier values.

  maxItems: 100

  - `"0-200k"`

  - `"200k-1M"`

- `ending_at: optional string`

  End of range, exclusive. When omitted, defaults to the earlier of now and `starting_at` + 31 days. The range may span at most 31 days. A `starting_at` or `ending_at` in the last second of a minute, such as 23:59:59, counts as the start of the next minute.

  format: date-time

- `exclude_deleted_users: optional boolean`

  If true, omit rows for users who are deleted (`deleted: true`). A page may contain fewer than `limit` rows; use `has_more` and `next_page` to paginate as usual.

  default: false

- `"group_by[]": optional array of "claude_tag_category" or "claude_tag_user_id" or "context_window" or 6 more`

  Break each actor's row out by the given dimensions. Accepts the same values as the bucketed `/usage_report` endpoint. `limit` bounds the number of (actor × time bucket × dimension) rows, so when dimensions or `bucket_width` are set, one actor may span several rows.

  maxItems: 100

  - `"claude_tag_category"`

  - `"claude_tag_user_id"`

  - `"context_window"`

  - `"inference_geo"`

  - `"model"`

  - `"product"`

  - `"rbac_group_id"`

  - `"slack_channel_id"`

  - `"speed"`

- `"inference_geos[]": optional array of BetaAnalyticsInferenceGeoFilter`

  Filter to specific inference regions. `not_available` matches rows where the region is unset. Use `group_by[]=inference_geo` to break out per-region values.

  maxItems: 100

  - `"global"`

  - `"not_available"`

  - `"us"`

- `limit: optional number`

  Number of rows per page (1-1000, default 20). There is one row per actor unless `group_by[]` or `bucket_width` splits an actor across rows. Rows split out by `cost_type` or `token_type` (cost endpoint only) are the exception: they do not count toward this limit, so `data` can exceed it.

  default: 20, minimum: 1, maximum: 1000

- `"models[]": optional array of string`

  Models to include. Defaults to all models. Use `group_by[]=model` to break out per-model values.

  maxItems: 100

- `order: optional "asc" or "desc"`

  Sort direction. Defaults to `desc`.

  default: desc

  - `"asc"`

  - `"desc"`

- `order_by: optional "output_tokens" or "requests" or "total_tokens" or "uncached_input_tokens"`

  Metric to rank actors by. Defaults to `total_tokens`.

  default: total_tokens

  - `"output_tokens"`

  - `"requests"`

  - `"total_tokens"`

  - `"uncached_input_tokens"`

- `page: optional string`

  Opaque cursor from a previous response's `next_page` field.

- `"products[]": optional array of BetaAnalyticsProductFilter`

  Product surfaces to include. Defaults to all products.

  maxItems: 100

  - `"chat"`

  - `"chat_cowork_unified"`

  - `"claude-tag"`

  - `"claude_code"`

  - `"claude_design"`

  - `"claude_in_chrome"`

  - `"claude_meetings"`

  - `"cowork"`

  - `"office_agent"`

  - `"science"`

- `"rbac_group_ids[]": optional array of string`

  Filter to usage attributed to specific RBAC groups. Accepts tagged RBAC group IDs (`rbac_group_...`) or bare group UUIDs. A row matches when the user belonged to any of the listed groups on the (UTC) day the usage occurred; usage with no group attribution never matches.

  maxItems: 100

- `"slack_channel_ids[]": optional array of string`

  Filter to usage originating from specific Slack channels. Use `group_by[]=slack_channel_id` to break out per-channel values.

  maxItems: 100

- `"speeds[]": optional array of "fast" or "standard"`

  Filter to fast or standard inference mode. Use `group_by[]=speed` to break out per-mode values.

  maxItems: 100

  - `"fast"`

  - `"standard"`

- `"user_ids[]": optional array of string`

  Filter to specific users by tagged user ID.

  maxItems: 100
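
The ranking parameters above can be combined to list the heaviest users over a range. This is a minimal sketch: the function name `top_users`, its argument order, and the choice to exclude deleted users are illustrative assumptions.

```bash
# top_users is a hypothetical helper: $1 order_by metric, $2 starting_at, $3 ending_at, $4 limit (default 20).
top_users() {
  # Reject anything that is not one of the documented order_by values.
  case "$1" in
    output_tokens|requests|total_tokens|uncached_input_tokens) ;;
    *) echo "unsupported order_by: $1" >&2; return 2 ;;
  esac
  # No group_by[] or bucket_width, so each row corresponds to one user.
  curl -sS -G https://api.anthropic.com/v1/organizations/analytics/user_usage_report \
      -H 'anthropic-version: 2026-10-21' \
      -H "Authorization: Bearer $ANTHROPIC_API_KEY" \
      --data-urlencode "starting_at=$2" \
      --data-urlencode "ending_at=$3" \
      -d "order_by=$1" \
      -d 'order=desc' \
      -d "limit=${4:-20}" \
      -d 'exclude_deleted_users=true'
}
```

For example, `top_users output_tokens 2026-09-01T00:00:00Z 2026-10-01T00:00:00Z 10` requests one page of up to 10 rows. With `exclude_deleted_users=true` the page can hold fewer than `limit` rows, so check `has_more` before treating it as the full list.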

#### Headers

- `"anthropic-version": optional string`

  The version of the Claude API you want to use.

  Read more about versioning and our version history [here](https://platform.claude.com/docs/en/api/versioning?sdk=http).

#### Returns

- `data: array of BetaAnalyticsUsageUsersItem`

  Rows for this page, ranked by `order_by` in the `order` direction. One row per user, or several per user when `group_by[]` or `bucket_width` breaks that user's usage or cost out across rows. Rows split out by `cost_type` or `token_type` (cost endpoint only) stay adjacent and are ranked as one unit.

  - `actor: BetaAnalyticsUserActor`

    The user this row's usage or cost is attributed to. Always a `user_actor`.

    - `BetaAnalyticsUserActor object`

      - `type: "user_actor"`

        Actor type. Always `"user_actor"`.

      - `deleted: boolean`

        True when the account has been deleted, or when the user is no longer a member of the organization or its associated organizations (for example, their membership was removed or they were deprovisioned via your identity provider). `email_address` and `name` follow the rules described on those fields. The `user_id` is still populated for reconciliation.

      - `email_address: string or null`

        The user's email address, including for most users who are no longer members of the organization or its associated organizations. Null when the account has been deleted and for system-minted service accounts, which have no person's mailbox behind them (check `name`). Can also be withheld (null) for a user who is no longer a member.

      - `name: string or null`

        The user's full name. Null when the user has not set a name. Returns `"Deleted User"` when the account itself has been deleted, or when the user is no longer a member of the organization or its associated organizations and the organization has chosen to hide the names of removed users. Otherwise, the name stays populated for removed users unless `email_address` is withheld, in which case the name is also null. Rows for system-minted service accounts show the service name (for example, `"Claude Security"`) or null.

      - `user_id: string`

        Tagged user ID.

  - `cache_creation: BetaCacheCreation`

    Input tokens used for cache creation, broken out by cache duration.

    - `ephemeral_1h_input_tokens: number`

      The number of input tokens used to create the 1-hour cache entry.

      default: 0, minimum: 0

    - `ephemeral_5m_input_tokens: number`

      The number of input tokens used to create the 5-minute cache entry.

      default: 0, minimum: 0

  - `cache_read_input_tokens: number`

    The number of input tokens read from the cache.

  - `claude_tag_category: BetaAnalyticsClaudeTagCategory or null`

    Claude Tag (Claude in Slack) spend category: `engaged` (a person addressed Claude in a channel or thread), `proactive` (Claude responded without being addressed), `scheduled` (a scheduled routine ran), `monitoring` (Claude watched a channel it was asked to monitor), or `dm` (direct messages with Claude). Populated only when `claude_tag_category` is in `group_by[]`; null for usage that is not Claude Tag. New categories may be added over time.

    - `"dm"`

    - `"engaged"`

    - `"monitoring"`

    - `"proactive"`

    - `"scheduled"`

  - `claude_tag_user_id: string or null`

    Slack user ID (for example `U0123ABCDEF`), not claude.ai user ID, of the member the Claude Tag (Claude in Slack) usage is attributed to. Populated only when `claude_tag_user_id` is in `group_by[]`. Null for usage that is not Claude Tag and for Claude Tag usage that is not attributed to a single user (for example, `monitoring` usage and `proactive` usage that Claude initiated), so per-user rows can sum to less than the Claude Tag total. This dimension cannot be combined with `group_by[]=rbac_group_id` or the `rbac_group_ids[]` filter.

  - `context_window: BetaAnalyticsContextWindow or null`

    Context-window pricing tier of the usage or cost. Null unless `context_window` is in `group_by[]`; it can also be null on grouped rows with no context-window tier, such as code execution.

    - `"0-200k"`

    - `"200k-1M"`

  - `ending_at: string or null`

    End of the row's UTC time bucket (exclusive), as an RFC 3339 timestamp; equal to `starting_at` plus one `bucket_width`. Null unless `bucket_width` is set.

    format: date-time

  - `inference_geo: "global" or "us" or null`

    Inference region of the usage or cost. Null unless `inference_geo` is in `group_by[]`; it can also be null on grouped rows where the region is not set (the rows that `inference_geos[]=not_available` matches).

    - `"global"`

    - `"us"`

  - `model: string or null`

    Model that produced the usage or cost, as a model name in the form the `models[]` filter accepts (for example, `claude-opus-5-5`). Null unless `model` is in `group_by[]`; it can also be null on grouped rows whose usage or cost is not attributed to a specific model, such as code execution or some flat fees.

  - `output_tokens: number`

    The number of output tokens generated.

  - `product: string or null`

    Product surface that produced the usage or cost. Null unless `product` is in `group_by[]`; it can also be null on grouped rows whose usage cannot be attributed to a known surface. Values include `chat`, `claude_code`, `cowork`, `office_agent`, `claude_in_chrome`, `claude_design`, `claude-tag`, `chat_cowork_unified`, `claude_meetings`, and `science`.

    `claude-tag` is Claude Tag, the Claude product in Slack.

    `chat_cowork_unified` is Chat and Cowork unified, Cowork's features inside claude.ai chat: chat and Cowork usage by a member who has it turned on is reported under this value instead of `chat` or `cowork`. It is accepted as a filter only where Chat and Cowork unified is available.

    `claude_meetings` is work that Claude Meetings runs for the organization rather than for a user account. Some of that work is reported under `claude_code` instead, including work from before the organization's reports began to show `claude_meetings`. Other Claude Meetings usage, such as Claude using a member's connectors in a meeting, is reported as a member's own usage and not under `claude_meetings`.

    `science` is Claude Science. Use of the Claude Science plugin in chat and Cowork can be reported under `chat`, `cowork`, or `chat_cowork_unified` instead.

    `cc_security_autopatch` is work that Claude Security runs for the organization. Some unattributed usage is reported as `other`.

  - `rbac_group_id: string or null`

    RBAC group (team) the usage is attributed to, as a public tagged `rbac_group_...` ID. This is the same form the activity resources use for this key, so a team has one ID across resources and the value can be passed back in the `rbac_group_ids[]` filter. Populated only when `rbac_group_id` is in `group_by[]`. Attribution uses any-membership semantics: a user in several groups contributes their full usage to each of those groups' rows, so the named-group rows overlap and their sum can exceed the organization total. A null value marks the single unassigned row: users in no group on that (UTC) day. For the true organization total, run the same query without `group_by[]`.

  - `requests: number or null`

    Number of API requests in this row's scope. For sandbox and code-execution events, this counts execution spans rather than HTTP requests (these rows have `product: null`).

  - `server_tool_use: BetaAnalyticsServerToolUse`

    Server-side tool usage metrics.

    - `web_search_requests: number`

      The number of web search requests made.

  - `slack_channel_id: string or null`

    Slack channel the usage originated from. Populated only when `slack_channel_id` is in `group_by[]`; null for usage outside Slack, for some Claude Tag usage that has no channel recorded, and for usage recorded before channel attribution was enabled.

  - `speed: "fast" or "standard" or null`

    Inference speed mode of the usage or cost: `fast` or `standard`. Null unless `speed` is in `group_by[]`.

    - `"fast"`

    - `"standard"`

  - `starting_at: string or null`

    Start of the row's UTC time bucket (inclusive), as an RFC 3339 timestamp. Null unless `bucket_width` is set; without it, each row aggregates the whole requested range, with the request's `starting_at` and `ending_at` each rounded down to the hour.

    format: date-time

  - `total_tokens: number`

    Total token count across all token types. This is the value the default `order_by` (`total_tokens`) sorts on.

  - `uncached_input_tokens: number`

    The number of uncached input tokens processed.

- `data_refreshed_at: string or null`

  RFC 3339 timestamp of the export this response was served from. Null when no export yet covers any part of the requested range, in which case `data` is empty. Data beyond this watermark is incomplete; for stable results, set `ending_at` to this value or earlier. Data is typically refreshed every 4 hours. Values can be revised as late events arrive and reconciliation runs, until about 7 days after the end of the calendar month the usage falls in; for example, values for October 1 can change until about November 7.

  format: date-time

- `has_more: boolean`

  Whether another page is available. When true, pass `next_page` as the `page` parameter to fetch it.

- `next_page: string or null`

  Opaque cursor for the next page, or null when `has_more` is false. Pass it as the `page` parameter, keeping the other parameters unchanged. A cursor can expire after the underlying data refreshes; the request then returns HTTP 410 and pagination must restart from the first page.

- `organization_id: string`

  ID of the Organization.
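
To see why rows grouped by `rbac_group_id` cannot be summed into an organization total, here is a minimal offline sketch. The users, group IDs, token counts, and the helpers `rows_by_group` and `sum_tokens` are all hypothetical; the script only mimics the any-membership rule and does not call the API.

```bash
# Hypothetical input. Columns: user, tokens, comma-separated groups ("null" = no group).
usage='alice 100 rbac_group_a,rbac_group_b
bob 50 rbac_group_a
carol 30 null'

# Hypothetical helper: credit each user's full usage to every group they belong to.
rows_by_group() {
  awk '{
    n = split($3, groups, ",")
    for (i = 1; i <= n; i++) total[groups[i]] += $2
  }
  END { for (g in total) print g, total[g] }' | sort
}

# Hypothetical helper: sum the second column of its input.
sum_tokens() {
  awk '{ sum += $2 } END { print sum }'
}

printf '%s\n' "$usage" | rows_by_group | sum_tokens   # 280: alice is counted twice
printf '%s\n' "$usage" | sum_tokens                   # 180: the ungrouped total
```

The grouped rows overshoot by exactly the usage of members who are counted more than once, which is why the ungrouped query is the one to use for totals.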

#### Example

```bash
curl -G https://api.anthropic.com/v1/organizations/analytics/user_usage_report \
    -H 'anthropic-version: 2026-10-21' \
    -H "Authorization: Bearer $ANTHROPIC_API_KEY" \
    -d 'starting_at=2026-09-01T00:00:00Z'
```
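
The request above returns only the first page. A minimal pagination sketch follows: it passes `next_page` back as `page`, keeps the other parameters unchanged, and restarts from the first page on HTTP 410. The function name `fetch_all_pages` and the cap of three restarts are assumptions for illustration, as is the simplification that the cursor contains no JSON escape sequences (a JSON parser such as `jq` would be more robust than the regular expression used here).

```bash
# Hypothetical helper. Usage: fetch_all_pages URL [extra curl arguments...]
# Prints the body of every page once the final page has been fetched.
fetch_all_pages() {
  local url=$1; shift
  local cursor="" restarts=0 response status body
  local -a pages=() page_arg=()
  # Matches a string next_page; does not match null (the last page).
  # Assumption: the cursor contains no JSON escape sequences.
  local next_re='"next_page"[[:space:]]*:[[:space:]]*"([^"]+)"'

  while :; do
    page_arg=()
    if [[ -n $cursor ]]; then
      page_arg=(--data-urlencode "page=$cursor")
    fi
    # -w appends the HTTP status code on its own final line.
    response=$(curl -sS -G "$url" \
        -H 'anthropic-version: 2026-10-21' \
        -H "Authorization: Bearer $ANTHROPIC_API_KEY" \
        -w '\n%{http_code}' "$@" "${page_arg[@]}") || return 1
    status=${response##*$'\n'}
    body=${response%$'\n'*}

    # Expired cursor: discard collected pages and start over (assumed cap: 3 restarts).
    if [[ $status == 410 ]] && (( restarts < 3 )); then
      restarts=$((restarts + 1))
      cursor=""
      pages=()
      continue
    fi
    if [[ $status != 200 ]]; then
      echo "request failed with HTTP $status" >&2
      return 1
    fi

    pages+=("$body")
    [[ $body =~ $next_re ]] || break
    cursor=${BASH_REMATCH[1]}
  done

  printf '%s\n' "${pages[@]}"
}
```

Call it as `fetch_all_pages https://api.anthropic.com/v1/organizations/analytics/user_usage_report -d 'starting_at=2026-09-01T00:00:00Z'`. Pages are buffered until the end so that a restart does not emit the same rows twice.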

##### Response (200)

```json
{
  "data": [
    {
      "actor": {
        "deleted": true,
        "email_address": "jane@example.com",
        "name": "Jane Smith",
        "type": "user_actor",
        "user_id": "user_01AbCdEfGhIjKlMnOpQrSt"
      },
      "cache_creation": {
        "ephemeral_1h_input_tokens": 0,
        "ephemeral_5m_input_tokens": 0
      },
      "cache_read_input_tokens": 3200000,
      "claude_tag_category": "dm",
      "claude_tag_user_id": "U0123ABCDEF",
      "context_window": "0-200k",
      "ending_at": "2019-12-27T18:11:19.117Z",
      "inference_geo": "global",
      "model": "claude-opus-5-5",
      "output_tokens": 891000,
      "product": "chat",
      "rbac_group_id": "rbac_group_012rppKaSVsmTo6NqRDXQXNF",
      "requests": 128,
      "server_tool_use": {
        "web_search_requests": 10
      },
      "slack_channel_id": "C0123ABCDEF",
      "speed": "fast",
      "starting_at": "2019-12-27T18:11:19.117Z",
      "total_tokens": 5377000,
      "uncached_input_tokens": 1284500
    }
  ],
  "data_refreshed_at": "2019-12-27T18:11:19.117Z",
  "has_more": true,
  "next_page": "next_page",
  "organization_id": "org_013FP9SaFPBg7Kw7fetjn6cF"
}
```

## Organization › Analytics › Cost Report

### Get Cost Over Time

**GET** `/v1/organizations/analytics/cost_report`

[Legacy] Get cost in USD over time across a date range.

Returns cost bucketed by minute, hour, or day, optionally broken down by one or more `group_by[]` dimensions, such as model or cost type. Available to organizations on a Claude Enterprise plan. Requires an API key with the `read:analytics` scope.

This endpoint is one of the legacy Claude Enterprise usage and cost reports. For new integrations, use [`GET /v1/organizations/analytics/cost`](https://platform.claude.com/docs/en/api/beta/organization/analytics/cost/list?sdk=http) in the Usage and Cost Analytics API instead. To move an existing integration, see [Migrate from the Claude Enterprise usage and cost reports](https://platform.claude.com/docs/en/manage-claude/usage-cost-analytics-api?sdk=http#migrate-from-enterprise-analytics-reports).

#### Query parameters

- `starting_at: string`

  Start of range, inclusive, as an RFC 3339 timestamp with a time zone offset. Must be no earlier than 2026-01-01T00:00:00Z and, on the first page, on a UTC day no more than 456 days before the current UTC day.

  format: date-time

- `bucket_width: optional "1d" or "1h" or "1m"`

  Time bucket granularity.

  default: 1d

  - `"1d"`

  - `"1h"`

  - `"1m"`

- `"claude_tag_categories[]": optional array of BetaAnalyticsClaudeTagCategory`

  Filter to Claude Tag (Claude in Slack) usage in specific spend categories. Usage with no category never matches. Use `group_by[]=claude_tag_category` to break out per-category values.

  maxItems: 100

  - `"dm"`

  - `"engaged"`

  - `"monitoring"`

  - `"proactive"`

  - `"scheduled"`

- `"claude_tag_user_ids[]": optional array of string`

  Filter to Claude Tag (Claude in Slack) usage attributed to specific Slack users, by Slack user ID (for example, `U0123ABCDEF`), not claude.ai user ID. Usage that is not Claude Tag never matches, and neither does Claude Tag usage that is not attributed to a single user. Use `group_by[]=claude_tag_user_id` to break out per-user values.

  maxItems: 100

- `"context_windows[]": optional array of BetaAnalyticsContextWindow`

  Filter to specific context-window pricing tiers. Use `group_by[]=context_window` to break out per-tier values.

  maxItems: 100

  - `"0-200k"`

  - `"200k-1M"`

- `ending_at: optional string`

  End of range, exclusive. When omitted, defaults to the earlier of now and `starting_at` + 31 days. The range may span at most 31 days. A `starting_at` or `ending_at` in the last second of a minute, such as 23:59:59, counts as the start of the next minute.

  format: date-time

- `"group_by[]": optional array of "claude_tag_category" or "claude_tag_user_id" or "context_window" or 8 more`

  Dimensions to break each time bucket out by. Defaults to no grouping (one total per bucket). Each bucket reports at most its top 100 groups; a group beyond that cap has no row in that bucket (there is no remainder row), so grouped buckets are not exhaustive when a dimension has more than 100 distinct values.

  maxItems: 100

  - `"claude_tag_category"`

  - `"claude_tag_user_id"`

  - `"context_window"`

  - `"cost_type"`

  - `"inference_geo"`

  - `"model"`

  - `"product"`

  - `"rbac_group_id"`

  - `"slack_channel_id"`

  - `"speed"`

  - `"token_type"`

- `"inference_geos[]": optional array of BetaAnalyticsInferenceGeoFilter`

  Filter to specific inference regions. `not_available` matches rows where the region is unset. Use `group_by[]=inference_geo` to break out per-region values.

  maxItems: 100

  - `"global"`

  - `"not_available"`

  - `"us"`

- `limit: optional number`

  Maximum number of time buckets per page. Defaults and caps vary by `bucket_width` (`1d`: default 7, max 31; `1h`: default 24, max 168; `1m`: default 60, max 256).

  minimum: 1

- `"models[]": optional array of string`

  Models to include. Defaults to all models. Use `group_by[]=model` to break out per-model values.

  maxItems: 100

- `page: optional string`

  Opaque cursor from a previous response's `next_page` field.

- `"products[]": optional array of BetaAnalyticsProductFilter`

  Product surfaces to include. Defaults to all products. Use `group_by[]=product` to break out per-product values.

  maxItems: 100

  - `"chat"`

  - `"chat_cowork_unified"`

  - `"claude-tag"`

  - `"claude_code"`

  - `"claude_design"`

  - `"claude_in_chrome"`

  - `"claude_meetings"`

  - `"cowork"`

  - `"office_agent"`

  - `"science"`

- `"rbac_group_ids[]": optional array of string`

  Filter to usage attributed to specific RBAC groups. Accepts tagged RBAC group IDs (`rbac_group_...`) or bare group UUIDs. A row matches when the user belonged to any of the listed groups on the (UTC) day the usage occurred; usage with no group attribution never matches.

  maxItems: 100

- `"slack_channel_ids[]": optional array of string`

  Filter to usage originating from specific Slack channels. Use `group_by[]=slack_channel_id` to break out per-channel values.

  maxItems: 100

- `"speeds[]": optional array of "fast" or "standard"`

  Filter to fast or standard inference mode. Use `group_by[]=speed` to break out per-mode values.

  maxItems: 100

  - `"fast"`

  - `"standard"`

- `"user_ids[]": optional array of string`

  Filter to specific users by tagged user ID.

  maxItems: 100
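
Because one request may span at most 31 days, a longer period has to be fetched as several requests. The sketch below splits a range into back-to-back windows; `split_range` is a hypothetical helper, and it assumes GNU `date` (the `-d` option behaves differently in BSD and macOS `date`).

```bash
# Hypothetical helper. Usage: split_range START END
# Prints one "starting_at ending_at" pair per window of at most 31 days.
# Assumption: GNU date is available.
split_range() {
  local start end next
  local step=$((31 * 86400))   # 31 days in seconds
  start=$(date -u -d "$1" +%s) || return 1
  end=$(date -u -d "$2" +%s) || return 1

  while (( start < end )); do
    # Stop the window at 31 days or at the overall end, whichever comes first.
    next=$(( start + step < end ? start + step : end ))
    printf '%s %s\n' \
        "$(date -u -d "@$start" +%FT%TZ)" \
        "$(date -u -d "@$next" +%FT%TZ)"
    start=$next
  done
}

split_range 2026-07-01T00:00:00Z 2026-09-15T00:00:00Z
# 2026-07-01T00:00:00Z 2026-08-01T00:00:00Z
# 2026-08-01T00:00:00Z 2026-09-01T00:00:00Z
# 2026-09-01T00:00:00Z 2026-09-15T00:00:00Z
```

Since `starting_at` is inclusive and `ending_at` is exclusive, reusing one window's end as the next window's start leaves no gap and no overlap.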

#### Headers

- `"anthropic-version": optional string`

  The version of the Claude API you want to use.

  Read more about versioning and our version history [here](https://platform.claude.com/docs/en/api/versioning?sdk=http).

#### Returns

- `data: array of BetaAnalyticsCostReportTimeBucket`

  Time buckets for this page, oldest first: one per `bucket_width` interval, including intervals with no data (their `results` list is empty). A page holds at most `limit` buckets.

  - `ending_at: string`

    End of the time bucket (exclusive) in RFC 3339 format.

    format: date-time

  - `results: array of BetaAnalyticsCostBucketedResult`

    Rows for this time bucket. Empty when the bucket has no data; otherwise a single combined row when `group_by[]` is omitted, or one row per group (subject to the per-bucket group cap described on the `group_by[]` parameter).

    - `amount: string`

      Amount (post-discount, pre-credit) in fractional cents.

    - `claude_tag_category: BetaAnalyticsClaudeTagCategory or null`

      Claude Tag (Claude in Slack) spend category: `engaged` (a person addressed Claude in a channel or thread), `proactive` (Claude responded without being addressed), `scheduled` (a scheduled routine ran), `monitoring` (Claude watched a channel it was asked to monitor), or `dm` (direct messages with Claude). Populated only when `claude_tag_category` is in `group_by[]`; null for usage that is not Claude Tag. New categories may be added over time.

      - `"dm"`

      - `"engaged"`

      - `"monitoring"`

      - `"proactive"`

      - `"scheduled"`

    - `claude_tag_user_id: string or null`

      Slack user ID (for example, `U0123ABCDEF`), not claude.ai user ID, of the member the Claude Tag (Claude in Slack) usage is attributed to. Populated only when `claude_tag_user_id` is in `group_by[]`; null for usage that is not Claude Tag and for Claude Tag usage that is not attributed to a single user (for example, `monitoring` usage and `proactive` usage that Claude initiated), so per-user rows can sum to less than the Claude Tag total. Cannot be combined with `group_by[]=rbac_group_id` or the `rbac_group_ids[]` filter.

    - `context_window: BetaAnalyticsContextWindow or null`

      Context-window pricing tier of the usage or cost. Null unless `context_window` is in `group_by[]`; it can also be null on grouped rows with no context-window tier, such as code execution.

      - `"0-200k"`

      - `"200k-1M"`

    - `cost_type: BetaAnalyticsCostType or null`

      Cost component of this row when `cost_type` is in `group_by[]`; null otherwise, in which case `amount` is the combined total.

      - `"code_execution"`

      - `"tokens"`

      - `"web_search"`

    - `currency: string`

      Currency code for the cost amount. Currently always `"USD"`.

      default: USD

    - `inference_geo: "global" or "us" or null`

      Inference region of the usage or cost. Null unless `inference_geo` is in `group_by[]`; it can also be null on grouped rows where the region is not set (the rows that `inference_geos[]=not_available` matches).

      - `"global"`

      - `"us"`

    - `list_amount: string`

      List-price amount (pre-discount) in fractional cents.

    - `model: string or null`

      Model that produced the usage or cost, as a model name in the form the `models[]` filter accepts (for example, `claude-opus-5-5`). Null unless `model` is in `group_by[]`; it can also be null on grouped rows whose usage or cost is not attributed to a specific model, such as code execution or some flat fees.

    - `product: string or null`

      Product surface that produced the usage or cost. Null unless `product` is in `group_by[]`; it can also be null on grouped rows whose usage cannot be attributed to a known surface. Values include `chat`, `claude_code`, `cowork`, `office_agent`, `claude_in_chrome`, `claude_design`, `claude-tag`, `chat_cowork_unified`, `claude_meetings`, `science`, and `cc_security_autopatch`. Some unattributed usage is reported as `other`.

      - `claude-tag` is Claude Tag, the Claude product in Slack.

      - `chat_cowork_unified` is Chat and Cowork unified (Cowork's features inside claude.ai chat). Chat and Cowork usage by a member who has it turned on is reported under this value instead of `chat` or `cowork`. It is accepted as a filter only where Chat and Cowork unified is available.

      - `claude_meetings` is work that Claude Meetings runs for the organization rather than for a user account. Some of that work is reported under `claude_code` instead, including work from before the organization's reports began to show `claude_meetings`. Other Claude Meetings usage, such as Claude using a member's connectors in a meeting, is reported as that member's own usage and not under `claude_meetings`.

      - `science` is Claude Science. Use of the Claude Science plugin in chat and Cowork can be reported under `chat`, `cowork`, or `chat_cowork_unified` instead.

      - `cc_security_autopatch` is work that Claude Security runs for the organization.

    - `rbac_group_id: string or null`

      RBAC group (team) the usage is attributed to, as a public tagged `rbac_group_...` ID. The activity resources use the same spelling for this key, so a team has one ID across resources and the value round-trips as an `rbac_group_ids[]` filter. Populated only when `rbac_group_id` is in `group_by[]`. Attribution uses any-membership semantics: a user in several groups contributes their full usage to each of those groups' rows, so the named-group rows overlap and their sum can exceed the organization total. A null value marks the single unassigned row: users in no group on that (UTC) day. For the true organization total, run the same query without `group_by[]`.

    - `requests: number or null`

      Number of API requests in this row's scope. Null when `group_by[]` includes `cost_type` or `token_type` (the count has no per-component attribution; read it from the ungrouped response). For sandbox and code-execution events, this counts execution spans rather than HTTP requests (these rows have `product: null`).

    - `slack_channel_id: string or null`

      Slack channel the usage originated from. Populated only when `slack_channel_id` is in `group_by[]`; null for usage outside Slack, for some Claude Tag usage that has no channel recorded, and for usage recorded before channel attribution was enabled.

    - `speed: "fast" or "standard" or null`

      Inference speed mode of the usage or cost: `fast` or `standard`. Null unless `speed` is in `group_by[]`.

      - `"fast"`

      - `"standard"`

    - `token_type: BetaAnalyticsTokenType or null`

      Token type when `token_type` is in `group_by[]` and the row's `cost_type` is `tokens`; null otherwise.

      - `"cache_creation.ephemeral_1h_input_tokens"`

      - `"cache_creation.ephemeral_5m_input_tokens"`

      - `"cache_read_input_tokens"`

      - `"output_tokens"`

      - `"uncached_input_tokens"`

  - `starting_at: string`

    Start of the time bucket (inclusive) in RFC 3339 format.

    format: date-time

- `data_refreshed_at: string or null`

  RFC 3339 timestamp of the newest data refresh this request reads, determined when the first page is served. Later pages return the same value unless the first page returned null. Null when no export yet covers any part of the requested range, in which case every bucket's `results` list is empty. Buckets beyond this watermark are incomplete; for stable results, set `ending_at` to this value or earlier. Data is typically refreshed every 4 hours. Values can be revised as late events arrive and reconciliation runs, until about 7 days after the end of the calendar month the usage falls in; for example, values for October 1 can change until about November 7.

  format: date-time

- `has_more: boolean`

  Whether another page is available. When true, pass `next_page` as the `page` parameter to fetch it.

- `next_page: string or null`

  Opaque cursor for the next page, or null when `has_more` is false. Pass it as the `page` parameter, keeping the other parameters unchanged. A cursor can expire after the underlying data refreshes; the request then returns HTTP 410 and pagination must restart from the first page.

- `organization_id: string`

  ID of the Organization.
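
`amount` and `list_amount` are strings in fractional cents, so they need converting before display. A minimal sketch, assuming both are plain decimal strings such as `12345.67`; the sample values, the helpers `cents_to_usd` and `discount_usd`, and the four-decimal rounding are hypothetical.

```bash
# Hypothetical helper: convert fractional cents to USD (100 cents = 1 USD).
# Assumption: the input is a plain decimal string.
cents_to_usd() {
  LC_ALL=C awk -v cents="$1" 'BEGIN { printf "%.4f\n", cents / 100 }'
}

# Hypothetical helper: list_amount (pre-discount) minus amount (post-discount), in USD.
discount_usd() {
  LC_ALL=C awk -v list="$1" -v net="$2" 'BEGIN { printf "%.4f\n", (list - net) / 100 }'
}

cents_to_usd 12345.67        # 123.4567
discount_usd 15000 12000.5   # 29.9950
```

`awk` uses floating-point arithmetic, which is adequate for display; for accounting, sum the values with a decimal type and round once at the end.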

#### Example

```bash
curl -G https://api.anthropic.com/v1/organizations/analytics/cost_report \
    -H 'anthropic-version: 2026-10-21' \
    -H "Authorization: Bearer $ANTHROPIC_API_KEY" \
    -d 'starting_at=2026-09-01T00:00:00Z'
```
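
To break each bucket out by more than one dimension, a request might look like the sketch below. The function name `cost_by_product_and_model` is hypothetical, and the sketch assumes that array parameters such as `group_by[]` are sent by repeating the key once per value.

```bash
# Hypothetical helper. Usage: cost_by_product_and_model STARTING_AT ENDING_AT
# Requests daily buckets, with one row per (product, model) group in each bucket.
# limit=31 is the maximum number of 1d buckets per page.
# Assumption: array parameters are sent as repeated keys.
cost_by_product_and_model() {
  curl -sS -G https://api.anthropic.com/v1/organizations/analytics/cost_report \
      -H 'anthropic-version: 2026-10-21' \
      -H "Authorization: Bearer $ANTHROPIC_API_KEY" \
      --data-urlencode "starting_at=$1" \
      --data-urlencode "ending_at=$2" \
      -d 'bucket_width=1d' \
      -d 'limit=31' \
      -d 'group_by[]=product' \
      -d 'group_by[]=model'
}
```

Call it as `cost_by_product_and_model 2026-09-01T00:00:00Z 2026-10-01T00:00:00Z`. The timestamps go through `--data-urlencode` so that an offset such as `+02:00` is percent-encoded; an unencoded `+` in a query string is commonly decoded as a space.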

##### Response (200)

```json
{
  "data": [
    {
      "ending_at": "2019-12-27T18:11:19.117Z",
      "results": [
        {
          "amount": "amount",
          "claude_tag_category": "dm",
          "claude_tag_user_id": "U0123ABCDEF",
          "context_window": "0-200k",
          "cost_type": "code_execution",
          "currency": "USD",
          "inference_geo": "global",
          "list_amount": "list_amount",
          "model": "claude-opus-5-5",
          "product": "chat",
          "rbac_group_id": "rbac_group_012rppKaSVsmTo6NqRDXQXNF",
          "requests": 0,
          "slack_channel_id": "C0123ABCDEF",
          "speed": "fast",
          "token_type": "cache_creation.ephemeral_1h_input_tokens"
        }
      ],
      "starting_at": "2019-12-27T18:11:19.117Z"
    }
  ],
  "data_refreshed_at": "2019-12-27T18:11:19.117Z",
  "has_more": true,
  "next_page": "next_page",
  "organization_id": "org_013FP9SaFPBg7Kw7fetjn6cF"
}
```
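
The `data_refreshed_at` rules suggest two client-side checks: keep `ending_at` at or before the watermark, and treat values as provisional until about the 7th of the following month. A minimal sketch, assuming GNU `date`; `stable_ending_at`, `revisable_until`, and the sample timestamps are hypothetical, and the 7th is an approximation rather than a guaranteed cutoff.

```bash
# Hypothetical helper. Usage: stable_ending_at REQUESTED_END DATA_REFRESHED_AT
# Prints the earlier timestamp; fails when the watermark is null (no export yet).
# Assumption: GNU date is available.
stable_ending_at() {
  local requested=$1 watermark=$2
  if [[ -z $watermark || $watermark == null ]]; then
    return 1
  fi
  if (( $(date -u -d "$requested" +%s) < $(date -u -d "$watermark" +%s) )); then
    echo "$requested"
  else
    echo "$watermark"
  fi
}

# Hypothetical helper. Usage: revisable_until YYYY-MM-DD
# Prints the approximate date until which that UTC day's values can change.
revisable_until() {
  local year=${1:0:4} month=$((10#${1:5:2}))   # 10# stops 08 and 09 parsing as octal
  if (( month == 12 )); then
    year=$((year + 1))
    month=1
  else
    month=$((month + 1))
  fi
  printf '%04d-%02d-07\n' "$year" "$month"
}

stable_ending_at 2026-10-01T00:00:00Z 2026-09-20T08:00:00Z   # 2026-09-20T08:00:00Z
revisable_until 2026-10-01                                   # 2026-11-07
```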

## Organization › Analytics › User Cost Report

### Get Per-User Cost

**GET** `/v1/organizations/analytics/user_cost_report`

[Legacy] Get per-user cost in USD across a date range.

Returns cost per user, ranked by spend; `group_by[]` or `bucket_width` splits a user across several rows. Use this endpoint to see which users account for the most cost.

Only cost attributed to a user account is included. Cost with no user account, such as Code Review usage and Claude Tag usage in Slack channels, is left out. Claude Tag one-to-one direct messages are included, with product `claude-tag`, only for members who have connected a Claude account. To see all cost by product, call `GET /v1/organizations/analytics/cost_report` with `group_by[]=product`.

Available to organizations on a Claude Enterprise plan. Requires an API key with the `read:analytics` scope.

This endpoint is one of the legacy Claude Enterprise usage and cost reports. For new integrations, use [`GET /v1/organizations/analytics/cost`](https://platform.claude.com/docs/en/api/beta/organization/analytics/cost/list?sdk=http) in the Usage and Cost Analytics API instead. To move an existing integration, see [Migrate from the Claude Enterprise usage and cost reports](https://platform.claude.com/docs/en/manage-claude/usage-cost-analytics-api?sdk=http#migrate-from-enterprise-analytics-reports).
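
As a minimal sketch of the main use case, the request below asks for the highest-spending users in a range. The function name `top_spenders` and its default of 10 users are assumptions for illustration.

```bash
# Hypothetical helper. Usage: top_spenders STARTING_AT ENDING_AT [COUNT]
# Ranks users by post-discount amount, highest first (COUNT defaults to an assumed 10).
top_spenders() {
  curl -sS -G https://api.anthropic.com/v1/organizations/analytics/user_cost_report \
      -H 'anthropic-version: 2026-10-21' \
      -H "Authorization: Bearer $ANTHROPIC_API_KEY" \
      --data-urlencode "starting_at=$1" \
      --data-urlencode "ending_at=$2" \
      -d 'order_by=amount' \
      -d 'order=desc' \
      -d "limit=${3:-10}"
}
```

Call it as `top_spenders 2026-09-01T00:00:00Z 2026-10-01T00:00:00Z 5`. With neither `group_by[]` nor `bucket_width` set, each row is one user, so `limit` is the number of users requested.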

#### Query parameters

- `starting_at: string`

  Start of range, inclusive, as an RFC 3339 timestamp with a time zone offset. Must be no earlier than 2026-01-01T00:00:00Z and, on the first page, on a UTC day no more than 456 days before the current UTC day.

  format: date-time

- `bucket_width: optional "1d" or "1h" or "1m"`

  Time bucket granularity. When set, each row's `starting_at` and `ending_at` are populated and one actor may span several rows (one per time bucket with usage). The time bucket counts toward `limit`, so one page can return multiple rows for the same actor. The `ending_at` parameter is required when `bucket_width` is set, and with `bucket_width="1m"` the range may span at most 24 hours. When omitted, each row aggregates the whole requested range, with the request's `starting_at` and `ending_at` each rounded down to the hour.

  - `"1d"`

  - `"1h"`

  - `"1m"`

- `"claude_tag_categories[]": optional array of BetaAnalyticsClaudeTagCategory`

  Filter to Claude Tag (Claude in Slack) usage in specific spend categories. Usage with no category never matches. Use `group_by[]=claude_tag_category` to break out per-category values.

  maxItems: 100

  - `"dm"`

  - `"engaged"`

  - `"monitoring"`

  - `"proactive"`

  - `"scheduled"`

- `"claude_tag_user_ids[]": optional array of string`

  Filter to Claude Tag (Claude in Slack) usage attributed to specific Slack users, by Slack user ID (for example, `U0123ABCDEF`), not claude.ai user ID. Usage that is not Claude Tag never matches, and neither does Claude Tag usage that is not attributed to a single user. Use `group_by[]=claude_tag_user_id` to break out per-user values.

  maxItems: 100

- `"context_windows[]": optional array of BetaAnalyticsContextWindow`

  Filter to specific context-window pricing tiers. Use `group_by[]=context_window` to break out per-tier values.

  maxItems: 100

  - `"0-200k"`

  - `"200k-1M"`

- `ending_at: optional string`

  End of range, exclusive. When omitted, defaults to the earlier of now and `starting_at` + 31 days. The range may span at most 31 days. A `starting_at` or `ending_at` in the last second of a minute, such as 23:59:59, counts as the start of the next minute.

  format: date-time

- `exclude_deleted_users: optional boolean`

  If true, omit rows for users who are deleted (`deleted: true`). A page may contain fewer than `limit` rows; use `has_more` and `next_page` to paginate as usual.

  default: false

- `"group_by[]": optional array of "claude_tag_category" or "claude_tag_user_id" or "context_window" or 8 more`

  Break each actor's row out by the given dimensions. Accepts the same values as the bucketed `/cost_report` endpoint. The `product`, `model`, `context_window`, `inference_geo`, and `speed` dimensions count toward `limit`, as does the time bucket when `bucket_width` is set.

  `cost_type` and `token_type` do not count toward `limit`, so a page can contain more rows than `limit` when either is requested. `cost_type` returns one row per cost component (tokens, web search, code execution). `token_type` returns one row per token type, each with `cost_type: "tokens"`. Combining both returns the per-token-type rows plus the web-search and code-execution rows.

  maxItems: 100

  - `"claude_tag_category"`

  - `"claude_tag_user_id"`

  - `"context_window"`

  - `"cost_type"`

  - `"inference_geo"`

  - `"model"`

  - `"product"`

  - `"rbac_group_id"`

  - `"slack_channel_id"`

  - `"speed"`

  - `"token_type"`

- `"inference_geos[]": optional array of BetaAnalyticsInferenceGeoFilter`

  Filter to specific inference regions. `not_available` matches rows where the region is unset. Use `group_by[]=inference_geo` to break out per-region values.

  maxItems: 100

  - `"global"`

  - `"not_available"`

  - `"us"`

- `limit: optional number`

  Number of rows per page (1-1000, default 20). One row per actor unless `group_by[]` or `bucket_width` splits an actor across rows. Rows split out by `cost_type` or `token_type` (cost endpoint only) do not count toward this limit, so `data` can exceed it.

  default: 20, minimum: 1, maximum: 1000

- `"models[]": optional array of string`

  Models to include. Defaults to all models. Use `group_by[]=model` to break out per-model values.

  maxItems: 100

- `order: optional "asc" or "desc"`

  Sort direction. Defaults to `desc`.

  default: desc

  - `"asc"`

  - `"desc"`

- `order_by: optional "amount" or "list_amount"`

  Metric to rank actors by. Defaults to `amount`.

  default: amount

  - `"amount"`

  - `"list_amount"`

- `page: optional string`

  Opaque cursor from a previous response's `next_page` field.

- `"products[]": optional array of BetaAnalyticsProductFilter`

  Product surfaces to include. Defaults to all products.

  maxItems: 100

  - `"chat"`

  - `"chat_cowork_unified"`

  - `"claude-tag"`

  - `"claude_code"`

  - `"claude_design"`

  - `"claude_in_chrome"`

  - `"claude_meetings"`

  - `"cowork"`

  - `"office_agent"`

  - `"science"`

- `"rbac_group_ids[]": optional array of string`

  Filter to usage attributed to specific RBAC groups. Accepts tagged RBAC group IDs (`rbac_group_...`) or bare group UUIDs. A row matches when the user belonged to any of the listed groups on the (UTC) day the usage occurred; usage with no group attribution never matches.

  maxItems: 100

- `"slack_channel_ids[]": optional array of string`

  Filter to usage originating from specific Slack channels. Use `group_by[]=slack_channel_id` to break out per-channel values.

  maxItems: 100

- `"speeds[]": optional array of "fast" or "standard"`

  Filter to fast or standard inference mode. Use `group_by[]=speed` to break out per-mode values.

  maxItems: 100

  - `"fast"`

  - `"standard"`

- `"user_ids[]": optional array of string`

  Filter to specific users by tagged user ID.

  maxItems: 100
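
The range rules for `ending_at` and `bucket_width` can be checked before sending a request. A minimal sketch, assuming GNU `date`; `check_user_cost_range` is a hypothetical helper that does not model the last-second-of-a-minute rounding or the limits on `starting_at`, so the server's validation remains authoritative.

```bash
# Hypothetical helper. Usage: check_user_cost_range STARTING_AT [ENDING_AT] [BUCKET_WIDTH]
# Returns 0 when the combination passes these checks, 1 otherwise.
# Assumption: GNU date is available.
check_user_cost_range() {
  local start=$1 end=${2:-} width=${3:-} span

  if [[ -z $end ]]; then
    if [[ -n $width ]]; then
      echo 'ending_at is required when bucket_width is set' >&2
      return 1
    fi
    return 0   # the server supplies the default ending_at
  fi

  # Length of the range in seconds.
  span=$(( $(date -u -d "$end" +%s) - $(date -u -d "$start" +%s) ))

  if (( span > 31 * 86400 )); then
    echo 'range may span at most 31 days' >&2
    return 1
  fi
  if [[ $width == 1m ]] && (( span > 86400 )); then
    echo 'with bucket_width=1m the range may span at most 24 hours' >&2
    return 1
  fi
  return 0
}

check_user_cost_range 2026-09-01T00:00:00Z 2026-09-02T00:00:00Z 1m && echo valid   # valid
```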

#### Headers

- `"anthropic-version": optional string`

  The version of the Claude API you want to use.

  Read more about versioning and our version history [here](https://platform.claude.com/docs/en/api/versioning?sdk=http).

#### Returns

- `data: array of BetaAnalyticsCostUsersItem`

  Rows for this page, ranked by `order_by` in the `order` direction. One row per user, or several per user when `group_by[]` or `bucket_width` breaks that user's usage or cost out across rows. Rows split out by `cost_type` or `token_type` (cost endpoint only) stay adjacent and are ranked as one unit.

  - `actor: BetaAnalyticsUserActor`

    The user this row's usage or cost is attributed to. Always a `user_actor`.

    - `BetaAnalyticsUserActor object`

      - `type: "user_actor"`

        Actor type. Always `"user_actor"`.

      - `deleted: boolean`

        True when the account has been deleted, or when the user is no longer a member of the organization or its associated organizations (for example, their membership was removed or they were deprovisioned via your identity provider). `email_address` and `name` follow the rules described on those fields. The `user_id` is still populated for reconciliation.

      - `email_address: string or null`

        The user's email address, including for most users who are no longer members of the organization or its associated organizations. Null when the account has been deleted and for system-minted service accounts, which have no person's mailbox behind them (check `name`). Can also be withheld (null) for a user who is no longer a member.

      - `name: string or null`

        The user's full name. Null when the user has not set a name. Returns `"Deleted User"` when the account itself has been deleted, or when the user is no longer a member of the organization or its associated organizations and the organization has chosen to hide the names of removed users. Otherwise, the name stays populated for removed users unless `email_address` is withheld, in which case the name is also null. Rows for system-minted service accounts show the service name (for example, `"Claude Security"`) or null.

      - `user_id: string`

        Tagged user ID.

  - `amount: string`

    Amount (post-discount, pre-credit) in fractional cents (minor units).

  - `claude_tag_category: BetaAnalyticsClaudeTagCategory or null`

    Claude Tag (Claude in Slack) spend category: `engaged` (a person addressed Claude in a channel or thread), `proactive` (Claude responded without being addressed), `scheduled` (a scheduled routine ran), `monitoring` (Claude watched a channel it was asked to monitor), or `dm` (direct messages with Claude). Populated only when `claude_tag_category` is in `group_by[]`; null for usage that is not Claude Tag. New categories may be added over time.

    - `"dm"`

    - `"engaged"`

    - `"monitoring"`

    - `"proactive"`

    - `"scheduled"`

  - `claude_tag_user_id: string or null`

    Slack user ID (for example, `U0123ABCDEF`), not claude.ai user ID, of the member the Claude Tag (Claude in Slack) usage is attributed to. Populated only when `claude_tag_user_id` is in `group_by[]`; null for usage that is not Claude Tag and for Claude Tag usage that is not attributed to a single user (for example, `monitoring` usage and `proactive` usage that Claude initiated), so per-user rows can sum to less than the Claude Tag total. Cannot be combined with `group_by[]=rbac_group_id` or the `rbac_group_ids[]` filter.

  - `context_window: BetaAnalyticsContextWindow or null`

    Context-window pricing tier of the usage or cost. Null unless `context_window` is in `group_by[]`; it can also be null on grouped rows with no context-window tier, such as code execution.

    - `"0-200k"`

    - `"200k-1M"`

  - `cost_type: BetaAnalyticsCostType or null`

    Cost component of this row; null when the row holds the combined total.

    - `"code_execution"`

    - `"tokens"`

    - `"web_search"`

  - `currency: string`

    Currency code for the cost amount. Currently always `"USD"`.

    default: USD

  - `ending_at: string or null`

    End of the row's UTC time bucket (exclusive), as an RFC 3339 timestamp; equal to `starting_at` plus one `bucket_width`. Null unless `bucket_width` is set.

    format: date-time

  - `inference_geo: "global" or "us" or null`

    Inference region of the usage or cost. Null unless `inference_geo` is in `group_by[]`; it can also be null on grouped rows where the region is not set (the rows that `inference_geos[]=not_available` matches).

    - `"global"`

    - `"us"`

  - `list_amount: string`

    List-price amount (pre-discount) in fractional cents.

  - `model: string or null`

    Model that produced the usage or cost, as a model name in the form the `models[]` filter accepts (for example, `claude-opus-5-5`). Null unless `model` is in `group_by[]`; it can also be null on grouped rows whose usage or cost is not attributed to a specific model, such as code execution or some flat fees.

  - `product: string or null`

    Product surface that produced the usage or cost. Null unless `product` is in `group_by[]`; it can also be null on grouped rows whose usage cannot be attributed to a known surface. Values include `chat`, `claude_code`, `cowork`, `office_agent`, `claude_in_chrome`, `claude_design`, `claude-tag`, `chat_cowork_unified`, `claude_meetings`, `science`, and `cc_security_autopatch`. Some unattributed usage is reported as `other`.

    - `claude-tag` is Claude Tag, the Claude product in Slack.

    - `chat_cowork_unified` is Chat and Cowork unified (Cowork's features inside claude.ai chat). Chat and Cowork usage by a member who has it turned on is reported under this value instead of `chat` or `cowork`. It is accepted as a filter only where Chat and Cowork unified is available.

    - `claude_meetings` is work that Claude Meetings runs for the organization rather than for a user account. Some of that work is reported under `claude_code` instead, including work from before the organization's reports began to show `claude_meetings`. Other Claude Meetings usage, such as Claude using a member's connectors in a meeting, is reported as that member's own usage and not under `claude_meetings`.

    - `science` is Claude Science. Use of the Claude Science plugin in chat and Cowork can be reported under `chat`, `cowork`, or `chat_cowork_unified` instead.

    - `cc_security_autopatch` is work that Claude Security runs for the organization.

  - `rbac_group_id: string or null`

    RBAC group (team) the usage is attributed to, as a public tagged ID (`rbac_group_...`). The activity resources use the same form for this key, so a team has one ID across resources, and the value round-trips as an `rbac_group_ids[]` filter value. Populated only when `rbac_group_id` is in `group_by[]`. Attribution uses any-membership semantics: a user in several groups contributes their full usage to each of those groups' rows, so the named-group rows overlap and their sum can exceed the organization total. A null value marks the single unassigned row: users in no group on that (UTC) day. For the true organization total, run the same query without `group_by[]`.

  - `requests: number or null`

    Number of API requests in this row's scope. Null when `group_by[]` includes `cost_type` or `token_type`, because the count has no per-component attribution; read it from the ungrouped response instead. For sandbox and code-execution events, this counts execution spans rather than HTTP requests (these rows surface with `product: null`).

  - `slack_channel_id: string or null`

    Slack channel the usage originated from. Populated only when `slack_channel_id` is in `group_by[]`; null for usage outside Slack, for some Claude Tag usage that has no channel recorded, and for usage recorded before channel attribution was enabled.

  - `speed: "fast" or "standard" or null`

    Inference speed mode of the usage or cost: `fast` or `standard`. Null unless `speed` is in `group_by[]`.

    - `"fast"`

    - `"standard"`

  - `starting_at: string or null`

    Start of the row's UTC time bucket (inclusive), as an RFC 3339 timestamp. Null unless `bucket_width` is set; without `bucket_width`, each row aggregates the requested range with `starting_at` and `ending_at` each rounded down to the hour.

    format: date-time

  - `token_type: BetaAnalyticsTokenType or null`

    Token type when `cost_type` is `tokens`; null otherwise.

    - `"cache_creation.ephemeral_1h_input_tokens"`

    - `"cache_creation.ephemeral_5m_input_tokens"`

    - `"cache_read_input_tokens"`

    - `"output_tokens"`

    - `"uncached_input_tokens"`

- `data_refreshed_at: string or null`

  RFC 3339 timestamp of the export this response was served from. Null when no export yet covers any part of the requested range, in which case `data` is empty. Data beyond this watermark is incomplete; for stable results, set `ending_at` to this value or earlier. Data is typically refreshed every 4 hours. Values can be revised as late events arrive and reconciliation runs, until about 7 days after the end of the calendar month the usage falls in; for example, values for October 1 can change until about November 7.

  format: date-time

- `has_more: boolean`

  Whether another page is available. When true, pass `next_page` as the `page` parameter to fetch it.

- `next_page: string or null`

  Opaque cursor for the next page, or null when `has_more` is false. Pass it as the `page` parameter, keeping the other parameters unchanged. A cursor can expire after the underlying data refreshes; the request then returns HTTP 410 and pagination must restart from the first page.

- `organization_id: string`

  ID of the Organization.
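
The paging rules for `next_page` (keep the other parameters unchanged, restart from the first page on HTTP 410) can be sketched as a loop. The function name `fetch_user_costs`, the cap of three restarts, and the `sed` extraction of the cursor are illustrative assumptions, not part of the API.

```bash
# Hypothetical helper: append every page of the report to a file.
# Usage: fetch_user_costs STARTING_AT OUTPUT_FILE
fetch_user_costs() {
  local start="$1" out="$2" page="" restarts=0 code body
  body=$(mktemp)
  : > "$out"
  while :; do
    # Send the same parameters on every call; add page only when a cursor exists.
    code=$(curl -sS -G -o "$body" -w '%{http_code}' \
      https://api.anthropic.com/v1/organizations/analytics/user_cost_report \
      -H 'anthropic-version: 2026-10-21' \
      -H "Authorization: Bearer $ANTHROPIC_API_KEY" \
      --data-urlencode "starting_at=$start" \
      ${page:+--data-urlencode "page=$page"})
    if [ "$code" = 410 ] && [ "$restarts" -lt 3 ]; then
      # Expired cursor: discard the collected pages and start over.
      # The limit of three restarts is an assumption.
      restarts=$((restarts + 1))
      page=""
      : > "$out"
      continue
    fi
    if [ "$code" != 200 ]; then
      echo "request failed with HTTP $code" >&2
      rm -f "$body"
      return 1
    fi
    cat "$body" >> "$out"
    echo >> "$out"
    # Simplified extraction: yields an empty string when next_page is null.
    page=$(sed -n 's/.*"next_page": *"\([^"]*\)".*/\1/p' "$body")
    [ -n "$page" ] || break
  done
  rm -f "$body"
}
```

For example, `fetch_user_costs 2026-09-01T00:00:00Z pages.json` collects the report with `starting_at` set to September 1. The output file is truncated on restart so that pages from before and after a data refresh are not mixed.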

#### Example

```bash
curl -G https://api.anthropic.com/v1/organizations/analytics/user_cost_report \
    -H 'anthropic-version: 2026-10-21' \
    -H "Authorization: Bearer $ANTHROPIC_API_KEY" \
    -d 'starting_at=2026-09-01T00:00:00Z'
```

##### Response (200)

```json
{
  "data": [
    {
      "actor": {
        "deleted": true,
        "email_address": "jane@example.com",
        "name": "Jane Smith",
        "type": "user_actor",
        "user_id": "user_01AbCdEfGhIjKlMnOpQrSt"
      },
      "amount": "41280.000000",
      "claude_tag_category": "dm",
      "claude_tag_user_id": "U0123ABCDEF",
      "context_window": "0-200k",
      "cost_type": "code_execution",
      "currency": "USD",
      "ending_at": "2019-12-27T18:11:19.117Z",
      "inference_geo": "global",
      "list_amount": "51600.000000",
      "model": "claude-opus-5-5",
      "product": "chat",
      "rbac_group_id": "rbac_group_012rppKaSVsmTo6NqRDXQXNF",
      "requests": 128,
      "slack_channel_id": "C0123ABCDEF",
      "speed": "fast",
      "starting_at": "2019-12-27T18:11:19.117Z",
      "token_type": "cache_creation.ephemeral_1h_input_tokens"
    }
  ],
  "data_refreshed_at": "2019-12-27T18:11:19.117Z",
  "has_more": true,
  "next_page": "next_page",
  "organization_id": "org_013FP9SaFPBg7Kw7fetjn6cF"
}
```
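
Because `list_amount` is in fractional cents, it needs a division by 100 to read as dollars. This minimal sketch converts the sample row's values, assuming `amount` uses the same unit as `list_amount`; the helper names `cents_to_usd` and `discount_pct` are hypothetical.

```bash
# Hypothetical helper: fractional cents to dollars, rounded for display.
cents_to_usd() {
  LC_ALL=C awk -v c="$1" 'BEGIN { printf "%.2f\n", c / 100 }'
}

# Hypothetical helper: discount of amount relative to list_amount, in percent.
# Assumption: amount and list_amount share the same unit.
discount_pct() {
  LC_ALL=C awk -v a="$1" -v l="$2" \
    'BEGIN { printf "%.1f\n", (l + 0 == 0 ? 0 : 100 * (1 - a / l)) }'
}

cents_to_usd 41280.000000               # 412.80
cents_to_usd 51600.000000               # 516.00
discount_pct 41280.000000 51600.000000  # 20.0
```

`awk` uses floating-point arithmetic, which is adequate for display; a decimal type is the safer choice when summing many rows.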

## Organization › Spend Limits

### Set Spend Limit

**POST** `/v1/organizations/spend_limits`

Set a spend limit.

This is an upsert keyed on (`scope`, `period`): setting a limit that already
exists overwrites it in place. A Claude Enterprise organization sets `user`
limits; its seat-tier, group, and organization-level defaults are configured
in claude.ai. A Claude Console organization sets `organization` and
`workspace` limits, which are monthly and always carry an amount. Setting
`organization` and `workspace` limits is in an early access preview. To
request access, contact your Anthropic account team.

#### Headers

- `"anthropic-version": optional string`

  The version of the Claude API you want to use.

  Read more about versioning and our version history [here](https://platform.claude.com/docs/en/api/versioning?sdk=http).

- `"anthropic-beta": optional array of AnthropicBeta`

  Optional header to specify the beta version(s) you want to use.

  - `string`

  - `"computer-use-2024-10-22"`

  - `"computer-use-2025-01-24"`

  - `"output-128k-2025-02-19"`

  - `"mcp-client-2025-04-04"`

  - `"mcp-client-2025-11-20"`

  - `"dev-full-thinking-2025-05-14"`

  - `"interleaved-thinking-2025-05-14"`

  - `"code-execution-2025-05-22"`

  - `"context-1m-2025-08-07"`

  - `"context-management-2025-06-27"`

  - `"model-context-window-exceeded-2025-08-26"`

  - `"fast-mode-2026-02-01"`

  - `"output-300k-2026-03-24"`

  - `"user-profiles-2026-03-24"`

  - `"user-profiles-2026-08-18"`

  - `"user-profiles-2026-09-04"`

  - `"advisor-tool-2026-03-01"`

  - `"managed-agents-2026-04-01"`

  - `"dreaming-2026-04-21"`

  - `"thinking-token-count-2026-05-13"`

  - `"server-side-fallback-2026-06-01"`

  - `"server-side-fallback-2026-07-01"`

  - `"fallback-credit-2026-06-01"`

  - `"fallback-credit-2026-07-01"`

  - `"agent-memory-2026-07-22"`

  - `"mid-conversation-tool-changes-2026-07-01"`

  - `"compact-2026-01-12"`

  - `"computer-use-2025-11-24"`

  - `"mcp-tunnels-2026-06-22"`

  - `"structured-outputs-2025-11-13"`

  - `"task-budgets-2026-03-13"`

  - `"thinking-display-updates-2026-08-18"`

  - `"mid-conversation-output-config-2026-07-01"`

  - `"thinking-binding-controls-2026-08-01"`

  - `"mid-conversation-system-clear-at-2026-08-21"`

  - `"compact-2026-09-04"`

  - `"inline-tools-2026-09-15"`

  - `"mcp-client-2026-09-15"`

  - `"ce-plugins-2026-09-01"`

  - `"spend-limit-reads-2026-09-26"`

  - `"telemetry-destinations-2026-08-11"`

  - `"webhooks-2026-10-07"`

  - `"admin-user-sign-out-2026-10-08"`

  - `"message-threads-2026-08-12"`

  - `"analytics-usage-cost-2026-08-24"`

  - `"experimental-claude-tag-2026-10-21"`

  - `"admin-ip-allowlist-2026-10-22"`

  - `"ce-claude-code-managed-settings-2026-10-06"`

  - `"ce-connectors-2026-09-16"`

  - `"ce-project-tags-2026-10-09"`

  - `"efs-2026-10-01"`

  - `"google-managed-data-controls-2026-09-01"`

  - `"mcp-client-2026-11-21"`

  - `"platform-efs-attestation-2026-11-05"`

  - `"resumption-2026-10-08"`

  - `"thinking-display-titles-2026-12-01"`

  - `"user-profiles-billing-2026-10-01"`

#### Body parameters

- `amount: string or null`

  Limit amount as a non-negative integer decimal string in the minor unit of the organization's billing currency (cents for USD): `"50000"` is $500.00. `null` sets an explicit no-limit override for this scope and `period` only. Each period resolves independently, so caps for other periods still apply.

- `scope: BetaSpendLimitUserScope or BetaSpendLimitOrganizationScope or BetaSpendLimitWorkspaceScope`

  What the limit applies to. Claude Enterprise organizations set `user` limits. Claude Console organizations set `organization` and `workspace` limits. Any other combination returns 400. Setting `organization` and `workspace` limits through the API is in an early access preview. To request access, contact your Anthropic account team.

  - `BetaSpendLimitUserScope object`

    Scope selecting a single member of the organization.

    - `type: "user"`

      Scope type. Always `user` for this scope.

      default: user

    - `user_id: string`

      Tagged ID of the member the spend limit applies to.

  - `BetaSpendLimitOrganizationScope object`

    - `type: "organization"`

      default: organization

  - `BetaSpendLimitWorkspaceScope object`

    Scope selecting one workspace of a Claude Console organization.

    - `type: "workspace"`

      Scope type. Always `workspace` for this scope.

      default: workspace

    - `workspace_id: string`

      Tagged ID of the workspace the spend limit applies to.

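- `period: optional BetaSpendLimitPeriod`

  Length of the window after which the limit resets. `organization` and `workspace` limits are always monthly.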

  - `"daily"`

  - `"monthly"`

  - `"weekly"`
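
The two forms of `amount` (a quoted string in minor units, or an unquoted `null`) are easy to mix up. The following sketch builds a `user`-scoped body, assuming a USD billing currency and whole-dollar input; the function `spend_limit_body` and its `none` keyword are hypothetical.

```bash
# Hypothetical helper: print a request body for a user-scoped limit.
# Usage: spend_limit_body USER_ID DOLLARS|none PERIOD
# Assumption: the billing currency is USD (100 cents per dollar).
spend_limit_body() {
  local amount
  case "$2" in
    none) amount=null ;;  # explicit no-limit override, sent unquoted
    '' | 0?* | *[!0-9]*)
      # Reject non-integers and leading zeros, which the shell reads as octal.
      echo "expected whole dollars or 'none'" >&2
      return 1
      ;;
    *) amount="\"$(($2 * 100))\"" ;;  # cents, sent as a JSON string
  esac
  printf '{"amount":%s,"scope":{"type":"user","user_id":"%s"},"period":"%s"}\n' \
    "$amount" "$1" "$3"
}

spend_limit_body user_01WxYzAbCdEfGhJkMnPqRsTu 500 monthly
spend_limit_body user_01WxYzAbCdEfGhJkMnPqRsTu none daily
```

The two bodies differ in `period`, so sending both would write two separate limits: the monthly cap of $500.00 still applies alongside the daily no-limit override.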

#### Returns

- `BetaSpendLimit object`

  A configured spend limit: a cap on metered spend for one scope and period.

  - `type: "spend_limit"`

    Object type. Always `spend_limit`.

    default: spend_limit

  - `id: string`

    Unique tagged ID of the spend limit (`spl_...`).

  - `amount: string or null`

    Limit amount as a non-negative integer decimal string in the minor unit of `currency` (cents for USD): `"50000"` is $500.00. `null` means no numeric cap is configured at this scope; see the effective report for whether a limit applies.

  - `auto_raise: BetaSpendLimitAutoRaise or null`

    Read-only. The automatic raise on this limit, or `null` if it has none. Only a Claude Enterprise member's per-user limit can have one. The raise is set when the member's spend-limit increase request is approved automatically, and Anthropic reverts the limit some time after the raise's `expires_at`.

    Setting the limit to a different amount before the revert, through this API or in claude.ai, ends the raise permanently: this field becomes `null` and the limit is not reverted, even if a later write sets the raised amount again. Setting the same amount leaves the raise in place, and the limit still reverts. A later period's automatic approval can start a new raise on the same limit.

    - `expires_at: string`

      RFC 3339 datetime at which the raise expires: the start of the limit's next period. The limit keeps the raised amount until Anthropic reverts it some time later, so this can be in the past.

      format: date-time

    - `reverts_to: BetaSpendLimitAutoRaiseRevertsTo`

      What the revert does: restore the member's earlier per-user amount, or remove this limit so an inherited one applies again.

      - `BetaSpendLimitAutoRaiseRevertsToAmount object`

        The member had a per-user limit before the raise. The revert restores
        this amount.

        - `type: "amount"`

          Always `amount` for this variant.

          default: amount

        - `amount: string`

          The per-user limit the member had before the raise, as a non-negative integer decimal string in the minor unit of the limit's `currency`.

      - `BetaSpendLimitAutoRaiseRevertsToInherited object`

        The member had no per-user limit for this period before the raise. The
        revert removes this limit, and any inherited limit applies again.

        - `type: "inherited"`

          Always `inherited` for this variant.

          default: inherited

    - `spend_limit_increase_request_id: string`

      Tagged ID (`slir_...`) of the spend-limit increase request whose automatic approval set this limit.

  - `created_at: string`

    RFC 3339 datetime at which the spend limit was created.

    format: date-time

  - `currency: string`

    ISO 4217 code of the organization's billing currency; the unit for `amount`.

  - `is_enabled: boolean`

    Read-only. `false` on an `organization` limit when extra usage is switched off for the organization; `amount` is kept and applies again when extra usage is switched back on. Always `true` for other limits.

  - `period: BetaSpendLimitPeriod`

    Length of the window after which the limit resets. `amount` caps spend within each period.

    - `"daily"`

    - `"monthly"`

    - `"weekly"`

  - `scope: BetaSpendLimitUserScope or BetaSpendLimitSeatTierScope or BetaSpendLimitRBACGroupScope or 4 more`

    What the limit applies to. A tagged union on `type`; each variant carries the identifier for its scope.

    - `BetaSpendLimitUserScope object`

      Scope selecting a single member of the organization.

      - `type: "user"`

        Scope type. Always `user` for this scope.

        default: user

      - `user_id: string`

        Tagged ID of the member the spend limit applies to.

    - `BetaSpendLimitSeatTierScope object`

      - `type: "seat_tier"`

        default: seat_tier

      - `seat_tier: string`

    - `BetaSpendLimitRBACGroupScope object`

      - `type: "rbac_group"`

        default: rbac_group

      - `rbac_group_id: string`

    - `BetaSpendLimitOrganizationServiceScope object`

      - `type: "organization_service"`

        default: organization_service

      - `service: string`

    - `BetaSpendLimitOrganizationScope object`

      - `type: "organization"`

        default: organization

    - `BetaSpendLimitWorkspaceScope object`

      Scope selecting one workspace of a Claude Console organization.

      - `type: "workspace"`

        Scope type. Always `workspace` for this scope.

        default: workspace

      - `workspace_id: string`

        Tagged ID of the workspace the spend limit applies to.

    - `BetaSpendLimitUsageTierScope object`

      Scope of the monthly spend cap Anthropic sets for a Claude Console
      organization from its usage tier, or a higher cap Anthropic granted the
      organization. Read-only; its `created_at` and `updated_at` are the
      organization's creation time, so `amount` can change while `updated_at` stays
      the same.

      - `type: "usage_tier"`

        Scope type. Always `usage_tier` for this scope.

        default: usage_tier

  - `updated_at: string`

    RFC 3339 datetime at which the spend limit was last modified.

    format: date-time
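
The `auto_raise` rule depends on the whole sequence of writes, not only the last one. This small local model illustrates it; `raise_outcome`, its output strings, and the amounts are hypothetical, and it makes no API calls.

```bash
# Hypothetical model of the auto_raise rule within a single period.
# Usage: raise_outcome RAISED_AMOUNT [WRITTEN_AMOUNT...]
raise_outcome() {
  local raised="$1" state="still reverts" amount
  shift
  for amount in "$@"; do
    # Any write of a different amount ends the raise; nothing re-arms it.
    [ "$amount" = "$raised" ] || state="not reverted"
  done
  echo "$state"
}

raise_outcome 80000 80000        # still reverts
raise_outcome 80000 60000 80000  # not reverted
```

In the second call, the final amount equals the raised amount, but the intermediate write of `60000` has already ended the raise.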

#### Errors

Any method can also return the general [HTTP errors](https://platform.claude.com/docs/en/api/errors?sdk=http).

Each code below is the value of `error.details.error_code` in the response body.

- `sandbox_egress_restricted` (HTTP status 403)

  The request came from a Claude sandbox with restricted network access, which is not allowed to make this request. Send it from outside the sandbox, or from a sandbox with unrestricted network access.

- `spend_limits_admin_api_writes_not_enabled` (HTTP status 403)

  The organization cannot retrieve, set, or delete spend limits with an Admin API credential.
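
Both errors use HTTP 403, so a client has to branch on `error.details.error_code` rather than on the status. A minimal sketch follows; the function `explain_error`, its messages, and the trimmed sample body are assumptions for illustration.

```bash
# Hypothetical helper: read an error body on stdin and print a next step.
explain_error() {
  local code
  # Simplified extraction of error.details.error_code; a JSON parser is more robust.
  code=$(sed -n 's/.*"error_code": *"\([^"]*\)".*/\1/p')
  case "$code" in
    sandbox_egress_restricted)
      echo "retry from outside the restricted sandbox" ;;
    spend_limits_admin_api_writes_not_enabled)
      echo "not enabled for Admin API credentials" ;;
    *)
      echo "unhandled error: ${code:-none}" ;;
  esac
}

# Assumed, trimmed error body containing only the documented path.
echo '{"error":{"details":{"error_code":"sandbox_egress_restricted"}}}' | explain_error
```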

#### Example

```bash
curl https://api.anthropic.com/v1/organizations/spend_limits \
    -H 'Content-Type: application/json' \
    -H 'anthropic-version: 2026-10-21' \
    -H "Authorization: Bearer $ANTHROPIC_API_KEY" \
    -d '{
          "amount": "50000",
          "scope": {
            "type": "user",
            "user_id": "user_01WxYzAbCdEfGhJkMnPqRsTu"
          },
          "period": "monthly"
        }'
```

##### Response (200)

```json
{
  "id": "id",
  "amount": "50000",
  "auto_raise": {
    "expires_at": "2019-12-27T18:11:19.117Z",
    "reverts_to": {
      "amount": "50000",
      "type": "amount"
    },
    "spend_limit_increase_request_id": "spend_limit_increase_request_id"
  },
  "created_at": "2019-12-27T18:11:19.117Z",
  "currency": "USD",
  "is_enabled": true,
  "period": "daily",
  "scope": {
    "type": "user",
    "user_id": "user_01WxYzAbCdEfGhJkMnPqRsTu"
  },
  "type": "spend_limit",
  "updated_at": "2019-12-27T18:11:19.117Z"
}
```
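
A Claude Console organization would send a `workspace` scope instead, with a monthly period and a non-null amount. This is a sketch, assuming the organization has early access; the wrapper `set_workspace_limit` is hypothetical.

```bash
# Hypothetical wrapper: set a monthly workspace limit.
# Usage: set_workspace_limit WORKSPACE_ID AMOUNT_IN_MINOR_UNITS
# Assumption: the organization has early access to workspace limits.
set_workspace_limit() {
  local body
  # Workspace limits always carry an amount, so reject null or empty input.
  case "$2" in
    '' | *[!0-9]*) echo "amount must be a non-negative integer" >&2; return 1 ;;
  esac
  body=$(printf '{"amount":"%s","scope":{"type":"workspace","workspace_id":"%s"},"period":"monthly"}' "$2" "$1")
  curl -sS https://api.anthropic.com/v1/organizations/spend_limits \
    -H 'Content-Type: application/json' \
    -H 'anthropic-version: 2026-10-21' \
    -H "Authorization: Bearer $ANTHROPIC_API_KEY" \
    -d "$body"
}
```

Running `set_workspace_limit "$WORKSPACE_ID" 50000` twice should leave a single limit, since the write is keyed on scope and period.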

### Get Spend Limit

**GET** `/v1/organizations/spend_limits/{spend_limit_id}`

Retrieve a spend limit by ID.

#### Path parameters

- `spend_limit_id: string`

  ID of the Spend Limit.

#### Headers

- `"anthropic-version": optional string`

  The version of the Claude API you want to use.

  Read more about versioning and our version history [here](https://platform.claude.com/docs/en/api/versioning?sdk=http).

#### Returns

- `BetaSpendLimit object`

  A configured spend limit: a cap on metered spend for one scope and period.

  - `type: "spend_limit"`

    Object type. Always `spend_limit`.

    default: spend_limit

  - `id: string`

    Unique tagged ID of the spend limit (`spl_...`).

  - `amount: string or null`

    Limit amount as a non-negative integer decimal string in the minor unit of `currency` (cents for USD): `"50000"` is $500.00. `null` means no numeric cap is configured at this scope; see the effective report for whether a limit applies.

  - `auto_raise: BetaSpendLimitAutoRaise or null`

    Read-only. The automatic raise on this limit, or `null` if it has none. Only a Claude Enterprise member's per-user limit can have one. The raise is set when the member's spend-limit increase request is approved automatically, and Anthropic reverts the limit some time after the raise's `expires_at`.

    Setting the limit to a different amount before the revert, through this API or in claude.ai, ends the raise permanently: this field becomes `null` and the limit is not reverted, even if a later write sets the raised amount again. Setting the same amount leaves the raise in place, and the limit still reverts. A later period's automatic approval can start a new raise on the same limit.

    - `expires_at: string`

      RFC 3339 datetime at which the raise expires: the start of the limit's next period. The limit keeps the raised amount until Anthropic reverts it some time later, so this can be in the past.

      format: date-time

    - `reverts_to: BetaSpendLimitAutoRaiseRevertsTo`

      What the revert does: restore the member's earlier per-user amount, or remove this limit so an inherited one applies again.

      - `BetaSpendLimitAutoRaiseRevertsToAmount object`

        The member had a per-user limit before the raise. The revert restores
        this amount.

        - `type: "amount"`

          Always `amount` for this variant.

          default: amount

        - `amount: string`

          The per-user limit the member had before the raise, as a non-negative integer decimal string in the minor unit of the limit's `currency`.

      - `BetaSpendLimitAutoRaiseRevertsToInherited object`

        The member had no per-user limit for this period before the raise. The
        revert removes this limit, and any inherited limit applies again.

        - `type: "inherited"`

          Always `inherited` for this variant.

          default: inherited

    - `spend_limit_increase_request_id: string`

      Tagged ID (`slir_...`) of the spend-limit increase request whose automatic approval set this limit.

  - `created_at: string`

    RFC 3339 datetime at which the spend limit was created.

    format: date-time

  - `currency: string`

    ISO 4217 code of the organization's billing currency; the unit for `amount`.

  - `is_enabled: boolean`

    Read-only. `false` on an `organization` limit when extra usage is switched off for the organization; `amount` is kept and applies again when extra usage is switched back on. Always `true` for other limits.

  - `period: BetaSpendLimitPeriod`

    Length of the window after which the limit resets. `amount` caps spend within each period.

    - `"daily"`

    - `"monthly"`

    - `"weekly"`

  - `scope: BetaSpendLimitUserScope or BetaSpendLimitSeatTierScope or BetaSpendLimitRBACGroupScope or 4 more`

    What the limit applies to. A tagged union on `type`; every variant except `organization` and `usage_tier` also carries the identifier for its scope.

    - `BetaSpendLimitUserScope object`

      Scope selecting a single member of the organization.

      - `type: "user"`

        Scope type. Always `user` for this scope.

        default: user

      - `user_id: string`

        Tagged ID of the member the spend limit applies to.

    - `BetaSpendLimitSeatTierScope object`

      - `type: "seat_tier"`

        default: seat_tier

      - `seat_tier: string`

    - `BetaSpendLimitRBACGroupScope object`

      - `type: "rbac_group"`

        default: rbac_group

      - `rbac_group_id: string`

    - `BetaSpendLimitOrganizationServiceScope object`

      - `type: "organization_service"`

        default: organization_service

      - `service: string`

    - `BetaSpendLimitOrganizationScope object`

      - `type: "organization"`

        default: organization

    - `BetaSpendLimitWorkspaceScope object`

      Scope selecting one workspace of a Claude Console organization.

      - `type: "workspace"`

        Scope type. Always `workspace` for this scope.

        default: workspace

      - `workspace_id: string`

        Tagged ID of the workspace the spend limit applies to.

    - `BetaSpendLimitUsageTierScope object`

      Scope of the monthly spend cap Anthropic sets for a Claude Console
      organization from its usage tier, or a higher cap Anthropic granted the
      organization. Read-only; its `created_at` and `updated_at` are the
      organization's creation time, so `amount` can change while `updated_at` stays
      the same.

      - `type: "usage_tier"`

        Scope type. Always `usage_tier` for this scope.

        default: usage_tier

  - `updated_at: string`

    RFC 3339 datetime at which the spend limit was last modified.

    format: date-time

#### Errors

Any method can also return the general [HTTP errors](https://platform.claude.com/docs/en/api/errors?sdk=http).

Each code below is the value of `error.details.error_code` in the response body.

- `spend_limits_admin_api_writes_not_enabled` (HTTP status 403)

  The organization cannot retrieve, set, or delete spend limits with an Admin API credential.

#### Example

```bash
curl "https://api.anthropic.com/v1/organizations/spend_limits/$SPEND_LIMIT_ID" \
    -H 'anthropic-version: 2026-10-21' \
    -H "Authorization: Bearer $ANTHROPIC_API_KEY"
```

##### Response (200)

```json
{
  "id": "id",
  "amount": "50000",
  "auto_raise": {
    "expires_at": "2019-12-27T18:11:19.117Z",
    "reverts_to": {
      "amount": "50000",
      "type": "amount"
    },
    "spend_limit_increase_request_id": "spend_limit_increase_request_id"
  },
  "created_at": "2019-12-27T18:11:19.117Z",
  "currency": "USD",
  "is_enabled": true,
  "period": "daily",
  "scope": {
    "type": "user",
    "user_id": "user_01WxYzAbCdEfGhJkMnPqRsTu"
  },
  "type": "spend_limit",
  "updated_at": "2019-12-27T18:11:19.117Z"
}
```
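
`reverts_to` is a union on `type`, and `auto_raise` itself can be `null`, so a client has three cases to handle. One way to sketch that is shown here; `describe_revert`, its messages, and the trimmed input are assumptions for illustration.

```bash
# Hypothetical helper: read a spend limit on stdin and describe any pending revert.
describe_revert() {
  local target
  # Flatten the JSON, then keep the contents of the reverts_to object.
  # This simplified parsing assumes reverts_to has no nested objects.
  target=$(tr -d ' \n' | sed -n 's/.*"reverts_to":{\([^}]*\)}.*/\1/p')
  case "$target" in
    *'"type":"amount"'*)
      printf 'reverts to %s\n' \
        "$(printf '%s\n' "$target" | sed 's/.*"amount":"\([0-9]*\)".*/\1/')" ;;
    *'"type":"inherited"'*)
      echo "limit is removed; any inherited limit applies" ;;
    *)
      echo "no automatic raise" ;;
  esac
}

echo '{"auto_raise": {"reverts_to": {"amount": "50000", "type": "amount"}}}' | describe_revert
# reverts to 50000
```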

### Delete Spend Limit

**DELETE** `/v1/organizations/spend_limits/{spend_limit_id}`

Delete a spend limit.

For a Claude Enterprise organization, this deletes a per-user override, and
the member falls back to any inherited spend limit for that period. The
organization's seat-tier, group, and organization-level limits cannot be
deleted through this endpoint. A Claude Console organization can delete its
`organization` and `workspace` limits, but not its `usage_tier` limit. Deleting
`organization` and `workspace` limits through the API is in an early access
preview.
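
These rules can be expressed as a client-side check before sending the request. In this sketch, `can_delete` and the labels `enterprise` and `console` are hypothetical, and treating every scope not named as deletable as non-deletable is an assumption.

```bash
# Hypothetical pre-check: succeed if this scope type is deletable here.
# Usage: can_delete enterprise|console SCOPE_TYPE
can_delete() {
  case "$1:$2" in
    enterprise:user) return 0 ;;                           # per-user override
    console:organization | console:workspace) return 0 ;;  # early access preview
    *) return 1 ;;  # assumption: all other combinations are not deletable
  esac
}

if can_delete console usage_tier; then echo yes; else echo no; fi  # no
```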

#### Path parameters

- `spend_limit_id: string`

  ID of the Spend Limit.

#### Headers

- `"anthropic-version": optional string`

  The version of the Claude API you want to use.

  Read more about versioning and our version history [here](https://platform.claude.com/docs/en/api/versioning?sdk=http).

#### Returns

- `type: "spend_limit_deleted"`

  default: spend_limit_deleted

- `spend_limit_id: string`

  ID of the deleted spend limit.

- `id: string`

  **Deprecated**: Use `spend_limit_id` instead; `id` always has the same value.

#### Errors

Any method can also return the general [HTTP errors](https://platform.claude.com/docs/en/api/errors?sdk=http).

Each code below is the value of `error.details.error_code` in the response body.

- `sandbox_egress_restricted` (HTTP status 403)

  The request came from a Claude sandbox with restricted network access, which is not allowed to make this request. Send it from outside the sandbox, or from a sandbox with unrestricted network access.

- `spend_limits_admin_api_writes_not_enabled` (HTTP status 403)

  The organization cannot retrieve, set, or delete spend limits with an Admin API credential.

#### Example

```bash
curl "https://api.anthropic.com/v1/organizations/spend_limits/$SPEND_LIMIT_ID" \
    -X DELETE \
    -H 'anthropic-version: 2026-10-21' \
    -H "Authorization: Bearer $ANTHROPIC_API_KEY"
```

##### Response (200)

```json
{
  "id": "id",
  "spend_limit_id": "spend_limit_id",
  "type": "spend_limit_deleted"
}
```
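
Since `id` is deprecated, new scripts should read `spend_limit_id`. A minimal sketch that confirms the deletion through that field follows; the wrapper `delete_spend_limit` and its messages are hypothetical.

```bash
# Hypothetical wrapper: delete a limit and confirm the returned ID.
# Usage: delete_spend_limit SPEND_LIMIT_ID
delete_spend_limit() {
  local body deleted
  # -f makes curl exit non-zero on HTTP error responses such as 403.
  body=$(curl -sSf -X DELETE \
    "https://api.anthropic.com/v1/organizations/spend_limits/$1" \
    -H 'anthropic-version: 2026-10-21' \
    -H "Authorization: Bearer $ANTHROPIC_API_KEY") || return 1
  # Read spend_limit_id rather than the deprecated id field.
  deleted=$(printf '%s\n' "$body" | sed -n 's/.*"spend_limit_id": *"\([^"]*\)".*/\1/p')
  if [ "$deleted" != "$1" ]; then
    echo "unexpected response" >&2
    return 1
  fi
  echo "deleted $deleted"
}
```

Call it as `delete_spend_limit "$SPEND_LIMIT_ID"`.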

### List Spend Limits

**GET** `/v1/organizations/spend_limits`

List the organization's spend limits.

A Claude Console organization's limits, including any read-only `usage_tier`
limit, are returned newest first. Listing them is in an early access preview.
To request access, contact your Anthropic account team. A Claude Enterprise
organization's limits are grouped by scope type, in the order `organization`,
`seat_tier`, `rbac_group`, `organization_service`, `user`; within a type, they
are returned in a fixed order that is not creation order.

#### Query parameters

- `limit: optional number`

  Maximum number of limits per page. Defaults to `20`.

  default: 20, minimum: 1, maximum: 1000

- `page: optional string`

  Opaque cursor from a previous response's `next_page` field.

- `"scope_type[]": optional array of "organization" or "organization_service" or "rbac_group" or 4 more`

  Return only limits with these scope types. Omit for all. A scope type that doesn't apply to the organization gets a 400 error.

  maxItems: 100

  - `"organization"`

  - `"organization_service"`

  - `"rbac_group"`

  - `"seat_tier"`

  - `"usage_tier"`

  - `"user"`

  - `"workspace"`

- `workspace_id: optional string`

  Return only the limits whose `scope.workspace_id` is this workspace (`wrkspc_...`). Claude Console organizations only; other organizations get a 400 error.
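
To filter by several scope types, this sketch repeats `scope_type[]` once per value, which is an assumption about how the array is encoded in the query string. The wrapper `list_limits_by_scope` is hypothetical.

```bash
# Hypothetical wrapper: list limits for the given scope types.
# Usage: list_limits_by_scope SCOPE_TYPE...
list_limits_by_scope() {
  local n=$# scope
  # Assumption: the array is sent as one scope_type[] pair per value.
  for scope in "$@"; do
    set -- "$@" --data-urlencode "scope_type[]=$scope"
  done
  shift "$n"  # drop the original arguments, keeping the curl options
  # -G sends the data as a query string; -g disables curl's [] globbing.
  curl -sS -g -G https://api.anthropic.com/v1/organizations/spend_limits \
    -H 'anthropic-version: 2026-10-21' \
    -H 'anthropic-beta: spend-limit-reads-2026-09-26' \
    -H "Authorization: Bearer $ANTHROPIC_API_KEY" \
    "$@"
}
```

For example, `list_limits_by_scope user rbac_group` suits a Claude Enterprise organization, while calling it with no arguments omits the filter and returns all scope types.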

#### Headers

- `"anthropic-version": optional string`

  The version of the Claude API you want to use.

  Read more about versioning and our version history [here](https://platform.claude.com/docs/en/api/versioning?sdk=http).

- `"anthropic-beta": array of AnthropicBeta`

  This endpoint is in beta: requests must send `spend-limit-reads-2026-09-26` in this header.

  - `string`

  - `"computer-use-2024-10-22"`

  - `"computer-use-2025-01-24"`

  - `"output-128k-2025-02-19"`

  - `"mcp-client-2025-04-04"`

  - `"mcp-client-2025-11-20"`

  - `"dev-full-thinking-2025-05-14"`

  - `"interleaved-thinking-2025-05-14"`

  - `"code-execution-2025-05-22"`

  - `"context-1m-2025-08-07"`

  - `"context-management-2025-06-27"`

  - `"model-context-window-exceeded-2025-08-26"`

  - `"fast-mode-2026-02-01"`

  - `"output-300k-2026-03-24"`

  - `"user-profiles-2026-03-24"`

  - `"user-profiles-2026-08-18"`

  - `"user-profiles-2026-09-04"`

  - `"advisor-tool-2026-03-01"`

  - `"managed-agents-2026-04-01"`

  - `"dreaming-2026-04-21"`

  - `"thinking-token-count-2026-05-13"`

  - `"server-side-fallback-2026-06-01"`

  - `"server-side-fallback-2026-07-01"`

  - `"fallback-credit-2026-06-01"`

  - `"fallback-credit-2026-07-01"`

  - `"agent-memory-2026-07-22"`

  - `"mid-conversation-tool-changes-2026-07-01"`

  - `"compact-2026-01-12"`

  - `"computer-use-2025-11-24"`

  - `"mcp-tunnels-2026-06-22"`

  - `"structured-outputs-2025-11-13"`

  - `"task-budgets-2026-03-13"`

  - `"thinking-display-updates-2026-08-18"`

  - `"mid-conversation-output-config-2026-07-01"`

  - `"thinking-binding-controls-2026-08-01"`

  - `"mid-conversation-system-clear-at-2026-08-21"`

  - `"compact-2026-09-04"`

  - `"inline-tools-2026-09-15"`

  - `"mcp-client-2026-09-15"`

  - `"ce-plugins-2026-09-01"`

  - `"spend-limit-reads-2026-09-26"`

  - `"telemetry-destinations-2026-08-11"`

  - `"webhooks-2026-10-07"`

  - `"admin-user-sign-out-2026-10-08"`

  - `"message-threads-2026-08-12"`

  - `"analytics-usage-cost-2026-08-24"`

  - `"experimental-claude-tag-2026-10-21"`

  - `"admin-ip-allowlist-2026-10-22"`

  - `"ce-claude-code-managed-settings-2026-10-06"`

  - `"ce-connectors-2026-09-16"`

  - `"ce-project-tags-2026-10-09"`

  - `"efs-2026-10-01"`

  - `"google-managed-data-controls-2026-09-01"`

  - `"mcp-client-2026-11-21"`

  - `"platform-efs-attestation-2026-11-05"`

  - `"resumption-2026-10-08"`

  - `"thinking-display-titles-2026-12-01"`

  - `"user-profiles-billing-2026-10-01"`

#### Returns

- `data: array of BetaSpendLimit`

  - `type: "spend_limit"`

    Object type. Always `spend_limit`.

    default: spend_limit

  - `id: string`

    Unique tagged ID of the spend limit (`spl_...`).

  - `amount: string or null`

    Limit amount as a non-negative integer decimal string in the minor unit of `currency` (cents for USD): `"50000"` is $500.00. `null` means no numeric cap is configured at this scope; see the effective report for whether a limit applies.

  - `auto_raise: BetaSpendLimitAutoRaise or null`

    Read-only. The automatic raise on this limit, or `null` if it has none. Only a Claude Enterprise member's per-user limit can have one. The raise is set when the member's spend-limit increase request is approved automatically, and Anthropic reverts the limit some time after the raise's `expires_at`.

    Setting the limit to a different amount before the revert, through this API or in claude.ai, ends the raise permanently: this field becomes `null` and the limit is not reverted, even if a later write sets the raised amount again. Setting the same amount leaves the raise in place, and the limit still reverts. A later period's automatic approval can start a new raise on the same limit.

    - `expires_at: string`

      RFC 3339 datetime at which the raise expires: the start of the limit's next period. The limit keeps the raised amount until Anthropic reverts it some time later, so this can be in the past.

      format: date-time

    - `reverts_to: BetaSpendLimitAutoRaiseRevertsTo`

      What the revert does: restore the member's earlier per-user amount, or remove this limit so an inherited one applies again.

      - `BetaSpendLimitAutoRaiseRevertsToAmount object`

        The member had a per-user limit before the raise. The revert restores
        this amount.

        - `type: "amount"`

          Always `amount` for this variant.

          default: amount

        - `amount: string`

          The per-user limit the member had before the raise, as a non-negative integer decimal string in the minor unit of the limit's `currency`.

      - `BetaSpendLimitAutoRaiseRevertsToInherited object`

        The member had no per-user limit for this period before the raise. The
        revert removes this limit, and any inherited limit applies again.

        - `type: "inherited"`

          Always `inherited` for this variant.

          default: inherited

    - `spend_limit_increase_request_id: string`

      Tagged ID (`slir_...`) of the spend-limit increase request whose automatic approval set this limit.

  - `created_at: string`

    RFC 3339 datetime at which the spend limit was created.

    format: date-time

  - `currency: string`

    ISO 4217 code of the organization's billing currency; the unit for `amount`.

  - `is_enabled: boolean`

    Read-only. `false` on an `organization` limit when extra usage is switched off for the organization; `amount` is kept and applies again when extra usage is switched back on. Always `true` for other limits.

  - `period: BetaSpendLimitPeriod`

    Length of the window after which the limit resets. `amount` caps spend within each period.

    - `"daily"`

    - `"monthly"`

    - `"weekly"`

  - `scope: BetaSpendLimitUserScope or BetaSpendLimitSeatTierScope or BetaSpendLimitRBACGroupScope or 4 more`

    What the limit applies to. A tagged union on `type`; every variant except `organization` and `usage_tier` also carries the identifier for its scope.

    - `BetaSpendLimitUserScope object`

      Scope selecting a single member of the organization.

      - `type: "user"`

        Scope type. Always `user` for this scope.

        default: user

      - `user_id: string`

        Tagged ID of the member the spend limit applies to.

    - `BetaSpendLimitSeatTierScope object`

      - `type: "seat_tier"`

        default: seat_tier

      - `seat_tier: string`

    - `BetaSpendLimitRBACGroupScope object`

      - `type: "rbac_group"`

        default: rbac_group

      - `rbac_group_id: string`

    - `BetaSpendLimitOrganizationServiceScope object`

      - `type: "organization_service"`

        default: organization_service

      - `service: string`

    - `BetaSpendLimitOrganizationScope object`

      - `type: "organization"`

        default: organization

    - `BetaSpendLimitWorkspaceScope object`

      Scope selecting one workspace of a Claude Console organization.

      - `type: "workspace"`

        Scope type. Always `workspace` for this scope.

        default: workspace

      - `workspace_id: string`

        Tagged ID of the workspace the spend limit applies to.

    - `BetaSpendLimitUsageTierScope object`

      Scope of the monthly spend cap Anthropic sets for a Claude Console
      organization from its usage tier, or a higher cap Anthropic granted the
      organization. Read-only; its `created_at` and `updated_at` are the
      organization's creation time, so `amount` can change while `updated_at` stays
      the same.

      - `type: "usage_tier"`

        Scope type. Always `usage_tier` for this scope.

        default: usage_tier

  - `updated_at: string`

    RFC 3339 datetime at which the spend limit was last modified.

    format: date-time

- `next_page: string or null`
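
Because `scope` is a tagged union, a client reads `type` first and then picks the matching identifier field. The following is a minimal sketch, assuming `jq` is installed; the function name `scope_label` and its output format are hypothetical.

```bash
# Hypothetical helper: reads one `scope` object on stdin and prints
# "type:identifier", or just "type" when the variant has no identifier.
# Assumes jq is installed.
scope_label() {
  jq -r '
    .type as $t
    # Map each scope type to the field that holds its identifier.
    | ({ user: "user_id",
         seat_tier: "seat_tier",
         rbac_group: "rbac_group_id",
         organization_service: "service",
         workspace: "workspace_id" }[$t]) as $key
    | if $key == null then $t else "\($t):\(.[$key])" end'
}
```

Any type missing from the map, including `organization` and `usage_tier`, falls through to the bare type name.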

#### Errors

Any method can also return the general [HTTP errors](https://platform.claude.com/docs/en/api/errors?sdk=http).

Each code below is the value of `error.details.error_code` in the response body.

- `organization_type_not_supported` (HTTP status 400)

  The endpoint does not support the organization's type. Each endpoint's description says which organization types it supports.

#### Example

```bash
curl https://api.anthropic.com/v1/organizations/spend_limits \
    -H 'anthropic-version: 2026-10-21' \
    -H 'anthropic-beta: spend-limit-reads-2026-09-26' \
    -H "Authorization: Bearer $ANTHROPIC_API_KEY"
```

##### Response (200)

```json
{
  "data": [
    {
      "id": "id",
      "amount": "50000",
      "auto_raise": {
        "expires_at": "2019-12-27T18:11:19.117Z",
        "reverts_to": {
          "amount": "50000",
          "type": "amount"
        },
        "spend_limit_increase_request_id": "spend_limit_increase_request_id"
      },
      "created_at": "2019-12-27T18:11:19.117Z",
      "currency": "USD",
      "is_enabled": true,
      "period": "daily",
      "scope": {
        "type": "user",
        "user_id": "user_01WxYzAbCdEfGhJkMnPqRsTu"
      },
      "type": "spend_limit",
      "updated_at": "2019-12-27T18:11:19.117Z"
    }
  ],
  "next_page": "next_page"
}
```
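
To see which limits are temporarily raised and what each revert will do, branch on `auto_raise` and `reverts_to.type`. This is a minimal sketch, assuming `jq` is installed; the function name `describe_raises` and its output wording are hypothetical.

```bash
# Hypothetical helper: reads a response body like the one above on stdin
# and prints one line per limit. Assumes jq is installed.
describe_raises() {
  jq -r '
    .data[]
    | if .auto_raise == null then
        "\(.id): no raise"
      elif .auto_raise.reverts_to.type == "amount" then
        # The member had a per-user limit; its earlier amount comes back.
        "\(.id): reverts to \(.auto_raise.reverts_to.amount) \(.currency) minor units"
      else
        # type "inherited": this limit is removed on revert.
        "\(.id): removed on revert, any inherited limit applies"
      end'
}
```

The sketch tests for `auto_raise` itself rather than comparing `expires_at` with the current time, because the raised amount stays in place until Anthropic reverts it.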

## Organization › Spend Limits › Effective

### List Effective Spend Limits

**GET** `/v1/organizations/spend_limits/effective`

List each member's effective spend limit and period-to-date spend.

Returns one row for each (member, period) pair for which the member resolves
a spend limit, along with the `source` scope that limit was inherited from.
Paginates by member, so a member's periods never split across pages.
Supported for Claude Enterprise organizations only, not for Claude Console
organizations.

#### Query parameters

- `limit: optional number`

  Maximum number of members per page. A member's period rows never split across pages, so a page may carry more rows than this. Defaults to `20`.

  default: 20, minimum: 1, maximum: 1000

- `page: optional string`

  Opaque cursor from a previous response's `next_page` field.

- `"period[]": optional array of BetaSpendLimitPeriod`

  Restrict the report to these limit periods. Omit to return, for each member, one row per period in which a spend limit resolves.

  maxItems: 3

  - `"daily"`

  - `"monthly"`

  - `"weekly"`

- `"user_ids[]": optional array of string`

  Restrict the report to these members, by tagged user ID (`user_...`). At most 100 entries.

  maxItems: 100
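
The array filters can be combined in one query string. The following is a minimal sketch, assuming arrays are sent as repeated `name[]=value` pairs with the brackets percent-encoded; the function name `effective_url` is hypothetical.

```bash
# Hypothetical helper: effective_url PERIOD [USER_ID...]
# Prints a request URL filtered to one period and up to 100 members.
# Assumption: array parameters are repeated name[]=value pairs, and
# tagged user IDs need no URL encoding.
effective_url() {
  period=$1
  shift
  if [ "$#" -gt 100 ]; then
    echo "user_ids[] accepts at most 100 entries" >&2
    return 1
  fi
  # %5B%5D is the percent-encoded form of "[]".
  url="https://api.anthropic.com/v1/organizations/spend_limits/effective?period%5B%5D=${period}"
  for id in "$@"; do
    url="${url}&user_ids%5B%5D=${id}"
  done
  printf '%s\n' "$url"
}

# Usage:
# curl "$(effective_url monthly user_01WxYzAbCdEfGhJkMnPqRsTu)" \
#     -H 'anthropic-version: 2026-10-21' \
#     -H "Authorization: Bearer $ANTHROPIC_API_KEY"
```

Encoding the brackets also keeps curl from treating them as a URL glob pattern.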

#### Headers

- `"anthropic-version": optional string`

  The version of the Claude API you want to use.

  Read more about versioning and our version history [here](https://platform.claude.com/docs/en/api/versioning?sdk=http).

#### Returns

- `data: array of BetaSpendSummary`

  - `actor: BetaSpendLimitUserActor or BetaSpendLimitScopedAPIKeyActor`

    - `BetaSpendLimitUserActor object`

      A user within the organization. `name` and `email_address` are
      null when the underlying account is unavailable or has been deleted;
      `deleted` is true only for deleted accounts.

      - `type: "user_actor"`

        Actor type. Always `user_actor`.

        default: user_actor

      - `deleted: boolean`

        True only when the underlying account has been deleted.

        default: false

      - `email_address: string or null`

        The user's email address. Null when the account is unavailable or has been deleted.

      - `name: string or null`

        The user's current display name. Null when the account is unavailable, has been deleted, or has no name set.

      - `user_id: string`

        Tagged ID of the user.

    - `BetaSpendLimitScopedAPIKeyActor object`

      A scoped Admin API key acting on behalf of the organization.

      - `type: "scoped_api_key_actor"`

        default: scoped_api_key_actor

      - `scoped_api_key_id: string`

  - `amount: string or null`

    Effective limit amount as a non-negative integer decimal string in the minor unit of `currency` (cents for USD). `null` means no limit applies for this row's `period`. Each period resolves independently, so another period may still cap this member.

  - `auto_raise: BetaSpendLimitAutoRaise or null`

    The `auto_raise` of the limit that `spend_limit_id` identifies: `null` unless `source` is the member's own per-user limit (type `user`) and that limit has an automatic raise.

    - `expires_at: string`

      RFC 3339 datetime at which the raise expires: the start of the limit's next period. The limit keeps the raised amount until Anthropic reverts it, which happens some time after expiry, so this timestamp can be in the past.

      format: date-time

    - `reverts_to: BetaSpendLimitAutoRaiseRevertsTo`

      What the revert does: restore the member's earlier per-user amount, or remove this limit so an inherited one applies again.

      - `BetaSpendLimitAutoRaiseRevertsToAmount object`

        The member had a per-user limit before the raise. The revert restores
        this amount.

        - `type: "amount"`

          Always `amount` for this variant.

          default: amount

        - `amount: string`

          The per-user limit the member had before the raise, as a non-negative integer decimal string in the minor unit of the limit's `currency`.

      - `BetaSpendLimitAutoRaiseRevertsToInherited object`

        The member had no per-user limit for this period before the raise. The
        revert removes this limit, and any inherited limit applies again.

        - `type: "inherited"`

          Always `inherited` for this variant.

          default: inherited

    - `spend_limit_increase_request_id: string`

      Tagged ID (`slir_...`) of the spend limit increase request whose automatic approval set this limit.

  - `currency: string`

    ISO 4217 code of the organization's billing currency; the unit for `amount` and `period_to_date_spend`.

  - `period: BetaSpendLimitPeriod`

    Period this row's effective limit and spend are reported for.

    - `"daily"`

    - `"monthly"`

    - `"weekly"`

  - `period_to_date_spend: string`

    The member's spend so far in the current period, as a non-negative decimal string in the minor unit of `currency` (cents for USD). May carry fractional minor units up to three decimal places (e.g. `"12050.5"`), because metered usage is not rounded to whole cents. Reads as `"0"` when the spend reading is temporarily unavailable.

  - `scope: BetaSpendLimitUserScope or BetaSpendLimitSeatTierScope or BetaSpendLimitRBACGroupScope or 4 more`

    - `BetaSpendLimitUserScope object`

      Scope selecting a single member of the organization.

      - `type: "user"`

        Scope type. Always `user` for this scope.

        default: user

      - `user_id: string`

        Tagged ID of the member the spend limit applies to.

    - `BetaSpendLimitSeatTierScope object`

      - `type: "seat_tier"`

        default: seat_tier

      - `seat_tier: string`

    - `BetaSpendLimitRBACGroupScope object`

      - `type: "rbac_group"`

        default: rbac_group

      - `rbac_group_id: string`

    - `BetaSpendLimitOrganizationServiceScope object`

      - `type: "organization_service"`

        default: organization_service

      - `service: string`

    - `BetaSpendLimitOrganizationScope object`

      - `type: "organization"`

        default: organization

    - `BetaSpendLimitWorkspaceScope object`

      Scope selecting one workspace of a Claude Console organization.

      - `type: "workspace"`

        Scope type. Always `workspace` for this scope.

        default: workspace

      - `workspace_id: string`

        Tagged ID of the workspace the spend limit applies to.

    - `BetaSpendLimitUsageTierScope object`

      Scope of the monthly spend cap Anthropic sets for a Claude Console
      organization from its usage tier, or a higher cap Anthropic granted the
      organization. Read-only; its `created_at` and `updated_at` are the
      organization's creation time, so `amount` can change while `updated_at` stays
      the same.

      - `type: "usage_tier"`

        Scope type. Always `usage_tier` for this scope.

        default: usage_tier

  - `source: BetaSpendLimitUserScope or BetaSpendLimitSeatTierScope or BetaSpendLimitRBACGroupScope or 4 more`

    The scope the spend limit was inherited from.

    - `BetaSpendLimitUserScope object`

      Scope selecting a single member of the organization.

    - `BetaSpendLimitSeatTierScope object`

    - `BetaSpendLimitRBACGroupScope object`

    - `BetaSpendLimitOrganizationServiceScope object`

    - `BetaSpendLimitOrganizationScope object`

    - `BetaSpendLimitWorkspaceScope object`

      Scope selecting one workspace of a Claude Console organization.

    - `BetaSpendLimitUsageTierScope object`

      Scope of the monthly spend cap Anthropic sets for a Claude Console
      organization from its usage tier, or a higher cap Anthropic granted the
      organization. Read-only; its `created_at` and `updated_at` are the
      organization's creation time, so `amount` can change while `updated_at` stays
      the same.

  - `spend_limit_id: string`

- `next_page: string or null`

  Opaque cursor to pass as the `page` query parameter to fetch the next page.
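
`amount` and `period_to_date_spend` share the same minor unit, so a row's remaining headroom can be estimated as their difference. This is a minimal sketch; the function name `remaining_minor`, the literal `null` argument, and clamping the result at zero are assumptions made for illustration.

```bash
# Hypothetical helper: remaining_minor AMOUNT PERIOD_TO_DATE_SPEND
# Prints remaining minor units with three decimals, the precision that
# period_to_date_spend can carry. Pass the literal "null" for no limit.
remaining_minor() {
  if [ "$1" = "null" ]; then
    echo "no limit for this period"
    return 0
  fi
  # awk handles the fractional spend; LC_ALL=C keeps "." as the separator.
  LC_ALL=C awk -v amount="$1" -v spent="$2" 'BEGIN {
    left = amount - spent
    if (left < 0) left = 0   # assumption: report overspend as zero headroom
    printf "%.3f\n", left
  }'
}

remaining_minor 50000 12050.5   # prints 37949.500
```

A spend of `"0"` can mean the reading is temporarily unavailable, so in that case the result may overstate the real headroom.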

#### Errors

Any method can also return the general [HTTP errors](https://platform.claude.com/docs/en/api/errors?sdk=http).

Each code below is the value of `error.details.error_code` in the response body.

- `organization_type_not_supported` (HTTP status 400)

  The endpoint does not support the organization's type. Each endpoint's description says which organization types it supports.
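
A client can branch on `error.details.error_code` instead of matching message text. The following is a minimal sketch, assuming `jq` is installed; the function name `explain_error` and its messages are hypothetical.

```bash
# Hypothetical helper: reads a JSON response body on stdin and prints a
# short explanation of its error code. Assumes jq is installed.
explain_error() {
  # "// empty" yields an empty string when the field is absent or null.
  code=$(jq -r '.error.details.error_code // empty')
  case "$code" in
    organization_type_not_supported)
      echo "endpoint does not support this organization type" ;;
    "")
      echo "no error_code in response" ;;
    *)
      echo "unhandled error_code: $code" ;;
  esac
}
```

When piping curl into this helper, omit `-f` so that the body of a 400 response is still printed.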

#### Example

```bash
curl https://api.anthropic.com/v1/organizations/spend_limits/effective \
    -H 'anthropic-version: 2026-10-21' \
    -H "Authorization: Bearer $ANTHROPIC_API_KEY"
```

##### Response (200)

```json
{
  "data": [
    {
      "actor": {
        "deleted": true,
        "email_address": "email_address",
        "name": "name",
        "type": "user_actor",
        "user_id": "user_01WxYzAbCdEfGhJkMnPqRsTu"
      },
      "amount": "50000",
      "auto_raise": {
        "expires_at": "2019-12-27T18:11:19.117Z",
        "reverts_to": {
          "amount": "50000",
          "type": "amount"
        },
        "spend_limit_increase_request_id": "spend_limit_increase_request_id"
      },
      "currency": "USD",
      "period": "daily",
      "period_to_date_spend": "12050.5",
      "scope": {
        "type": "user",
        "user_id": "user_01WxYzAbCdEfGhJkMnPqRsTu"
      },
      "source": {
        "type": "user",
        "user_id": "user_01WxYzAbCdEfGhJkMnPqRsTu"
      },
      "spend_limit_id": "spend_limit_id"
    }
  ],
  "next_page": "next_page"
}
```
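
To collect every row, feed each response's `next_page` back in as `page`. This is a minimal sketch, assuming `jq` is installed and that a `null` `next_page` marks the last page; the function name `list_effective_limits` and the page size of 100 are illustrative choices.

```bash
# Hypothetical helper: prints every effective-limit row as one JSON line.
# Assumptions: jq is installed, and next_page is null on the last page.
list_effective_limits() {
  page=""
  while :; do
    # Build the query arguments; send "page" only after the first request.
    set -- --data-urlencode "limit=100"
    if [ -n "$page" ]; then
      set -- "$@" --data-urlencode "page=$page"
    fi
    # -G sends the data as a query string; -f makes HTTP errors fail.
    body=$(curl -sSf -G \
      https://api.anthropic.com/v1/organizations/spend_limits/effective "$@" \
      -H 'anthropic-version: 2026-10-21' \
      -H "Authorization: Bearer $ANTHROPIC_API_KEY") || return 1
    printf '%s' "$body" | jq -c '.data[]'
    page=$(printf '%s' "$body" | jq -r '.next_page // empty')
    [ -n "$page" ] || break
  done
}
```

The loop stops on the cursor rather than on the row count, since `limit` counts members and a page may hold more rows than that.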

## Organization › Spend Limits › Increase Requests

### List Spend Limit Increase Requests

**GET** `/v1/organizations/spend_limit_increase_requests`

List spend limit increase requests, most recent first.

Pending requests include a live `spend_summary` for the requester.
Requests whose requester is no longer a member are excluded.

#### Query parameters

- `"actor_ids[]": optional array of string`

  Filter by requester, as `user_...` tagged IDs.

- `limit: optional number`

  Maximum number of requests per page. Defaults to `20`.

  default: 20, minimum: 1, maximum: 1000

- `page: optional string`

  Opaque cursor from a previous response's `next_page`.

- `"status[]": optional array of BetaSpendLimitIncreaseRequestStatus`

  Filter by status. Omit to return all.

  - `"approved"`

  - `"denied"`

  - `"pending"`
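
A common use of these filters is fetching the requests that still await a decision. The following is a minimal sketch, assuming array parameters are sent as repeated `name[]=value` pairs; the function name `list_pending_requests` is hypothetical, and it fetches only the first page.

```bash
# Hypothetical helper: list_pending_requests [USER_ID...]
# Fetches the first page of pending requests, optionally for given requesters.
# Assumption: array parameters are repeated name[]=value pairs, and
# tagged user IDs need no URL encoding.
list_pending_requests() {
  query="status%5B%5D=pending"   # status[]=pending, brackets percent-encoded
  for id in "$@"; do
    query="${query}&actor_ids%5B%5D=${id}"
  done
  curl -sSf "https://api.anthropic.com/v1/organizations/spend_limit_increase_requests?${query}" \
    -H 'anthropic-version: 2026-10-21' \
    -H "Authorization: Bearer $ANTHROPIC_API_KEY"
}
```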

#### Headers

- `"anthropic-version": optional string`

  The version of the Claude API you want to use.

  Read more about versioning and our version history [here](https://platform.claude.com/docs/en/api/versioning?sdk=http).

#### Returns

- `data: array of BetaSpendLimitIncreaseRequest`

  - `type: "spend_limit_increase_request"`

    default: spend_limit_increase_request

  - `id: string`

  - `actor: BetaSpendLimitIncreaseRequestActor`

    Who submitted the increase request.

    - `BetaSpendLimitUserActor object`

      A user within the organization. `name` and `email_address` are
      null when the underlying account is unavailable or has been deleted;
      `deleted` is true only for deleted accounts.

      - `type: "user_actor"`

        Actor type. Always `user_actor`.

        default: user_actor

      - `deleted: boolean`

        True only when the underlying account has been deleted.

        default: false

      - `email_address: string or null`

        The user's email address. Null when the account is unavailable or has been deleted.

      - `name: string or null`

        The user's current display name. Null when the account is unavailable, has been deleted, or has no name set.

      - `user_id: string`

        Tagged ID of the user.

    - `BetaSpendLimitScopedAPIKeyActor object`

      A scoped Admin API key acting on behalf of the organization.

      - `type: "scoped_api_key_actor"`

        default: scoped_api_key_actor

      - `scoped_api_key_id: string`

  - `created_at: string`

    format: date-time

  - `period: BetaSpendLimitPeriod`

    - `"daily"`

    - `"monthly"`

    - `"weekly"`

  - `resolution: BetaSpendLimitIncreaseRequestResolution or null`

    How the request was resolved, or `null` while it is pending.

    - `BetaSpendLimitIncreaseRequestDecisionResolution object`

      The request was resolved in some way other than automatic approval: an
      approve or deny call to this API, an admin's action in claude.ai, or an
      action by Anthropic.

      - `type: "decision"`

        Always `decision` for this variant.

        default: decision

    - `BetaSpendLimitIncreaseRequestAutoApprovalResolution object`

      The request was approved automatically under the organization's
      auto-approval setting. The member's per-user limit for the request's
      `period` was raised by a fixed amount for the rest of that period. While
      the raise is in place, that limit's `auto_raise` field says when it
      expires.

      - `type: "auto_approval"`

        Always `auto_approval` for this variant.

        default: auto_approval

      - `amount: string`

        The per-user limit the approval set, as a non-negative integer decimal string in the minor unit of `currency`.

      - `currency: string`

        ISO 4217 code of the currency of `amount` and `increase_amount`.

      - `increase_amount: string`

        The amount the approval added to the limit that had stopped the member, as a non-negative integer decimal string in the minor unit of `currency`.

  - `resolved_at: string or null`

    format: date-time

  - `resolved_by: BetaSpendLimitIncreaseRequestResolvedBy or null`

    Who approved or denied the increase request.

    - `BetaSpendLimitUserActor object`

      A user within the organization. `name` and `email_address` are
      null when the underlying account is unavailable or has been deleted;
      `deleted` is true only for deleted accounts.

    - `BetaSpendLimitScopedAPIKeyActor object`

      A scoped Admin API key acting on behalf of the organization.

  - `spend_summary: BetaSpendSummary or null`

    Per-member effective-limit report row, as returned by `GET /v1/organizations/spend_limits/effective`.

    - `actor: BetaSpendLimitUserActor or BetaSpendLimitScopedAPIKeyActor`

      - `BetaSpendLimitUserActor object`

        A user within the organization. `name` and `email_address` are
        null when the underlying account is unavailable or has been deleted;
        `deleted` is true only for deleted accounts.

      - `BetaSpendLimitScopedAPIKeyActor object`

        A scoped Admin API key acting on behalf of the organization.

    - `amount: string or null`

      Effective limit amount as a non-negative integer decimal string in the minor unit of `currency` (cents for USD). `null` means no limit applies for this row's `period`. Each period resolves independently, so another period may still cap this member.

    - `auto_raise: BetaSpendLimitAutoRaise or null`

      The `auto_raise` of the limit that `spend_limit_id` identifies: `null` unless `source` is the member's own per-user limit (type `user`) and that limit has an automatic raise.

      - `expires_at: string`

        RFC 3339 datetime at which the raise expires: the start of the limit's next period. The limit keeps the raised amount until Anthropic reverts it, which happens some time after expiry, so this timestamp can be in the past.

        format: date-time

      - `reverts_to: BetaSpendLimitAutoRaiseRevertsTo`

        What the revert does: restore the member's earlier per-user amount, or remove this limit so an inherited one applies again.

        - `BetaSpendLimitAutoRaiseRevertsToAmount object`

          The member had a per-user limit before the raise. The revert restores
          this amount.

          - `type: "amount"`

            Always `amount` for this variant.

            default: amount

          - `amount: string`

            The per-user limit the member had before the raise, as a non-negative integer decimal string in the minor unit of the limit's `currency`.

        - `BetaSpendLimitAutoRaiseRevertsToInherited object`

          The member had no per-user limit for this period before the raise. The
          revert removes this limit, and any inherited limit applies again.

          - `type: "inherited"`

            Always `inherited` for this variant.

            default: inherited

      - `spend_limit_increase_request_id: string`

        Tagged ID (`slir_...`) of the spend limit increase request whose automatic approval set this limit.

    - `currency: string`

      ISO 4217 code of the organization's billing currency; the unit for `amount` and `period_to_date_spend`.

    - `period: BetaSpendLimitPeriod`

      Period this row's effective limit and spend are reported for.

    - `period_to_date_spend: string`

      The member's spend so far in the current period, as a non-negative decimal string in the minor unit of `currency` (cents for USD). May carry fractional minor units up to three decimal places (e.g. `"12050.5"`), because metered usage is not rounded to whole cents. Reads as `"0"` when the spend reading is temporarily unavailable.

    - `scope: BetaSpendLimitUserScope or BetaSpendLimitSeatTierScope or BetaSpendLimitRBACGroupScope or 4 more`

      - `BetaSpendLimitUserScope object`

        Scope selecting a single member of the organization.

        - `type: "user"`

          Scope type. Always `user` for this scope.

          default: user

        - `user_id: string`

          Tagged ID of the member the spend limit applies to.

      - `BetaSpendLimitSeatTierScope object`

        - `type: "seat_tier"`

          default: seat_tier

        - `seat_tier: string`

      - `BetaSpendLimitRBACGroupScope object`

        - `type: "rbac_group"`

          default: rbac_group

        - `rbac_group_id: string`

      - `BetaSpendLimitOrganizationServiceScope object`

        - `type: "organization_service"`

          default: organization_service

        - `service: string`

      - `BetaSpendLimitOrganizationScope object`

        - `type: "organization"`

          default: organization

      - `BetaSpendLimitWorkspaceScope object`

        Scope selecting one workspace of a Claude Console organization.

        - `type: "workspace"`

          Scope type. Always `workspace` for this scope.

          default: workspace

        - `workspace_id: string`

          Tagged ID of the workspace the spend limit applies to.

      - `BetaSpendLimitUsageTierScope object`

        Scope of the monthly spend cap Anthropic sets for a Claude Console
        organization from its usage tier, or a higher cap Anthropic granted the
        organization. Read-only; its `created_at` and `updated_at` are the
        organization's creation time, so `amount` can change while `updated_at` stays
        the same.

        - `type: "usage_tier"`

          Scope type. Always `usage_tier` for this scope.

          default: usage_tier

    - `source: BetaSpendLimitUserScope or BetaSpendLimitSeatTierScope or BetaSpendLimitRBACGroupScope or 4 more`

      - `BetaSpendLimitUserScope object`

        Scope selecting a single member of the organization.

      - `BetaSpendLimitSeatTierScope object`

      - `BetaSpendLimitRBACGroupScope object`

      - `BetaSpendLimitOrganizationServiceScope object`

      - `BetaSpendLimitOrganizationScope object`

      - `BetaSpendLimitWorkspaceScope object`

        Scope selecting one workspace of a Claude Console organization.

      - `BetaSpendLimitUsageTierScope object`

        Scope of the monthly spend cap Anthropic sets for a Claude Console
        organization from its usage tier, or a higher cap Anthropic granted the
        organization. Read-only; its `created_at` and `updated_at` are the
        organization's creation time, so `amount` can change while `updated_at` stays
        the same.

    - `spend_limit_id: string`

  - `status: BetaSpendLimitIncreaseRequestStatus`

    - `"approved"`

    - `"denied"`

    - `"pending"`

- `next_page: string or null`

  Opaque cursor to pass as the `page` query parameter to fetch the next page.
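
The `resolution` field separates pending, auto-approved, and otherwise decided requests. This is a minimal sketch, assuming `jq` is installed and that the limit before an automatic approval equals `amount` minus `increase_amount`; the function name `summarize_requests` and its output wording are hypothetical.

```bash
# Hypothetical helper: reads a list response on stdin and prints one line
# per increase request. Assumes jq is installed.
summarize_requests() {
  jq -r '
    .data[]
    | if .resolution == null then
        "\(.id): pending"
      elif .resolution.type == "auto_approval" then
        .resolution as $r
        # Assumption: limit before approval = amount - increase_amount.
        | (($r.amount | tonumber) - ($r.increase_amount | tonumber)) as $before
        | "\(.id): auto-approved, \($before) to \($r.amount) \($r.currency) minor units"
      else
        # type "decision": status tells whether it was approved or denied.
        "\(.id): \(.status) by decision"
      end'
}
```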

#### Example

```bash
curl https://api.anthropic.com/v1/organizations/spend_limit_increase_requests \
    -H 'anthropic-version: 2026-10-21' \
    -H "Authorization: Bearer $ANTHROPIC_API_KEY"
```

##### Response (200)

```json
{
  "data": [
    {
      "id": "id",
      "actor": {
        "deleted": true,
        "email_address": "email_address",
        "name": "name",
        "type": "user_actor",
        "user_id": "user_01WxYzAbCdEfGhJkMnPqRsTu"
      },
      "created_at": "2019-12-27T18:11:19.117Z",
      "period": "daily",
      "resolution": {
        "type": "decision"
      },
      "resolved_at": "2019-12-27T18:11:19.117Z",
      "resolved_by": {
        "deleted": true,
        "email_address": "email_address",
        "name": "name",
        "type": "user_actor",
        "user_id": "user_01WxYzAbCdEfGhJkMnPqRsTu"
      },
      "spend_summary": {
        "actor": {
          "deleted": true,
          "email_address": "email_address",
          "name": "name",
          "type": "user_actor",
          "user_id": "user_01WxYzAbCdEfGhJkMnPqRsTu"
        },
        "amount": "50000",
        "auto_raise": {
          "expires_at": "2019-12-27T18:11:19.117Z",
          "reverts_to": {
            "amount": "50000",
            "type": "amount"
          },
          "spend_limit_increase_request_id": "spend_limit_increase_request_id"
        },
        "currency": "USD",
        "period": "daily",
        "period_to_date_spend": "12050.5",
        "scope": {
          "type": "user",
          "user_id": "user_01WxYzAbCdEfGhJkMnPqRsTu"
        },
        "source": {
          "type": "user",
          "user_id": "user_01WxYzAbCdEfGhJkMnPqRsTu"
        },
        "spend_limit_id": "spend_limit_id"
      },
      "status": "approved",
      "type": "spend_limit_increase_request"
    }
  ],
  "next_page": "next_page"
}
```

### Get Spend Limit Increase Request

**GET** `/v1/organizations/spend_limit_increase_requests/{spend_limit_increase_request_id}`

Retrieve a spend limit increase request.

While `pending`, the response includes a live `spend_summary` for the
requester at the request's period.

#### Path parameters

- `spend_limit_increase_request_id: string`

  Tagged ID (`slir_...`) of the spend limit increase request.
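
Before deciding on a request, it can help to see its status next to the requester's live spend. The following is a minimal sketch, assuming `jq` is installed; the function name `request_status` and its output format are hypothetical.

```bash
# Hypothetical helper: request_status SPEND_LIMIT_INCREASE_REQUEST_ID
# Prints the status, plus spend against the limit when a summary is present.
# Assumes jq is installed.
request_status() {
  body=$(curl -sSf \
    "https://api.anthropic.com/v1/organizations/spend_limit_increase_requests/$1" \
    -H 'anthropic-version: 2026-10-21' \
    -H "Authorization: Bearer $ANTHROPIC_API_KEY") || return 1
  printf '%s' "$body" | jq -r '
    .spend_summary as $s
    | if $s == null then .status
      # A null amount means no limit applies for that period.
      else "\(.status): spent \($s.period_to_date_spend) of \($s.amount // "no limit") (\($s.period))"
      end'
}
```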

#### Headers

- `"anthropic-version": optional string`

  The version of the Claude API you want to use.

  Read more about versioning and our version history [here](https://platform.claude.com/docs/en/api/versioning?sdk=http).

#### Returns

- `BetaSpendLimitIncreaseRequest object`

  - `type: "spend_limit_increase_request"`

    default: spend_limit_increase_request

  - `id: string`

  - `actor: BetaSpendLimitIncreaseRequestActor`

    Who submitted the increase request.

    - `BetaSpendLimitUserActor object`

      A user within the organization. `name` and `email_address` are
      null when the underlying account is unavailable or has been deleted;
      `deleted` is true only for deleted accounts.

      - `type: "user_actor"`

        Actor type. Always `user_actor`.

        default: user_actor

      - `deleted: boolean`

        True only when the underlying account has been deleted.

        default: false

      - `email_address: string or null`

        The user's email address. Null when the account is unavailable or has been deleted.

      - `name: string or null`

        The user's current display name. Null when the account is unavailable, has been deleted, or has no name set.

      - `user_id: string`

        Tagged ID of the user.

    - `BetaSpendLimitScopedAPIKeyActor object`

      A scoped Admin API key acting on behalf of the organization.

      - `type: "scoped_api_key_actor"`

        default: scoped_api_key_actor

      - `scoped_api_key_id: string`

  - `created_at: string`

    format: date-time

  - `period: BetaSpendLimitPeriod`

    - `"daily"`

    - `"monthly"`

    - `"weekly"`

  - `resolution: BetaSpendLimitIncreaseRequestResolution or null`

    How the request was resolved, or `null` while it is pending.

    - `BetaSpendLimitIncreaseRequestDecisionResolution object`

      The request was resolved in some way other than automatic approval: an
      approve or deny call to this API, an admin's action in claude.ai, or an
      action by Anthropic.

      - `type: "decision"`

        Always `decision` for this variant.

        default: decision

    - `BetaSpendLimitIncreaseRequestAutoApprovalResolution object`

      The request was approved automatically under the organization's
      auto-approval setting. The member's per-user limit for the request's
      `period` was raised by a fixed amount for the rest of that period. While
      the raise is in place, that limit's `auto_raise` field says when it
      expires.

      - `type: "auto_approval"`

        Always `auto_approval` for this variant.

        default: auto_approval

      - `amount: string`

        The per-user limit the approval set, as a non-negative integer decimal string in the minor unit of `currency`.

      - `currency: string`

        ISO 4217 code of the currency of `amount` and `increase_amount`.

      - `increase_amount: string`

        The amount the approval added to the limit that had stopped the member, as a non-negative integer decimal string in the minor unit of `currency`.

  - `resolved_at: string or null`

    format: date-time

  - `resolved_by: BetaSpendLimitIncreaseRequestResolvedBy or null`

    Who approved or denied the increase request.

    - `BetaSpendLimitUserActor object`

      A user within the organization. `name` and `email_address` are
      null when the underlying account is unavailable or has been deleted;
      `deleted` is true only for deleted accounts.

    - `BetaSpendLimitScopedAPIKeyActor object`

      A scoped Admin API key acting on behalf of the organization.

  - `spend_summary: BetaSpendSummary or null`

    Per-member effective-limit report row, as returned by `GET /v1/organizations/spend_limits/effective`.

    - `actor: BetaSpendLimitUserActor or BetaSpendLimitScopedAPIKeyActor`

      - `BetaSpendLimitUserActor object`

        A user within the organization. `name` and `email_address` are
        null when the underlying account is unavailable or has been deleted;
        `deleted` is true only for deleted accounts.

      - `BetaSpendLimitScopedAPIKeyActor object`

        A scoped Admin API key acting on behalf of the organization.

    - `amount: string or null`

      Effective limit amount as a non-negative integer decimal string in the minor unit of `currency` (cents for USD). `null` means no limit applies for this row's `period`. Each period resolves independently, so another period may still cap this member.

    - `auto_raise: BetaSpendLimitAutoRaise or null`

      The `auto_raise` of the limit that `spend_limit_id` identifies: `null` unless `source` is the member's own per-user limit (type `user`) and that limit has an automatic raise.

      - `expires_at: string`

        RFC 3339 datetime at which the raise expires: the start of the limit's next period. The limit keeps the raised amount until Anthropic reverts it, which happens some time after expiry, so this timestamp can be in the past.

        format: date-time

      - `reverts_to: BetaSpendLimitAutoRaiseRevertsTo`

        What the revert does: restore the member's earlier per-user amount, or remove this limit so an inherited one applies again.

        - `BetaSpendLimitAutoRaiseRevertsToAmount object`

          The member had a per-user limit before the raise. The revert restores
          this amount.

          - `type: "amount"`

            Always `amount` for this variant.

            default: amount

          - `amount: string`

            The per-user limit the member had before the raise, as a non-negative integer decimal string in the minor unit of the limit's `currency`.

        - `BetaSpendLimitAutoRaiseRevertsToInherited object`

          The member had no per-user limit for this period before the raise. The
          revert removes this limit, and any inherited limit applies again.

          - `type: "inherited"`

            Always `inherited` for this variant.

            default: inherited

      - `spend_limit_increase_request_id: string`

        Tagged ID (`slir_...`) of the spend limit increase request whose automatic approval set this limit.

    - `currency: string`

      ISO 4217 code of the organization's billing currency; the unit for `amount` and `period_to_date_spend`.

    - `period: BetaSpendLimitPeriod`

      Period this row's effective limit and spend are reported for.

    - `period_to_date_spend: string`

      The member's spend so far in the current period, as a non-negative decimal string in the minor unit of `currency` (cents for USD). May carry fractional minor units up to three decimal places (e.g. `"12050.5"`), because metered usage is not rounded to whole cents. Reads as `"0"` when the spend reading is temporarily unavailable.

    - `scope: BetaSpendLimitUserScope or BetaSpendLimitSeatTierScope or BetaSpendLimitRBACGroupScope or 4 more`

      - `BetaSpendLimitUserScope object`

        Scope selecting a single member of the organization.

        - `type: "user"`

          Scope type. Always `user` for this scope.

          default: user

        - `user_id: string`

          Tagged ID of the member the spend limit applies to.

      - `BetaSpendLimitSeatTierScope object`

        - `type: "seat_tier"`

          default: seat_tier

        - `seat_tier: string`

      - `BetaSpendLimitRBACGroupScope object`

        - `type: "rbac_group"`

          default: rbac_group

        - `rbac_group_id: string`

      - `BetaSpendLimitOrganizationServiceScope object`

        - `type: "organization_service"`

          default: organization_service

        - `service: string`

      - `BetaSpendLimitOrganizationScope object`

        - `type: "organization"`

          default: organization

      - `BetaSpendLimitWorkspaceScope object`

        Scope selecting one workspace of a Claude Console organization.

        - `type: "workspace"`

          Scope type. Always `workspace` for this scope.

          default: workspace

        - `workspace_id: string`

          Tagged ID of the workspace the spend limit applies to.

      - `BetaSpendLimitUsageTierScope object`

        Scope of the monthly spend cap Anthropic sets for a Claude Console
        organization from its usage tier, or a higher cap Anthropic granted the
        organization. Read-only; the limit's `created_at` and `updated_at` are the
        organization's creation time, so `amount` can change while `updated_at` stays
        the same.

        - `type: "usage_tier"`

          Scope type. Always `usage_tier` for this scope.

          default: usage_tier

    - `source: BetaSpendLimitUserScope or BetaSpendLimitSeatTierScope or BetaSpendLimitRBACGroupScope or 4 more`

      - `BetaSpendLimitUserScope object`

        Scope selecting a single member of the organization.

      - `BetaSpendLimitSeatTierScope object`

      - `BetaSpendLimitRBACGroupScope object`

      - `BetaSpendLimitOrganizationServiceScope object`

      - `BetaSpendLimitOrganizationScope object`

      - `BetaSpendLimitWorkspaceScope object`

        Scope selecting one workspace of a Claude Console organization.

      - `BetaSpendLimitUsageTierScope object`

        Scope of the monthly spend cap Anthropic sets for a Claude Console
        organization from its usage tier, or a higher cap Anthropic granted the
        organization. Read-only; the limit's `created_at` and `updated_at` are the
        organization's creation time, so `amount` can change while `updated_at` stays
        the same.

    - `spend_limit_id: string`

  - `status: BetaSpendLimitIncreaseRequestStatus`

    - `"approved"`

    - `"denied"`

    - `"pending"`
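
In `spend_summary`, `amount` is an integer string while `period_to_date_spend` may carry up to three decimal places, so shell integer arithmetic cannot subtract them directly. A minimal sketch of computing the remaining headroom, assuming both values were already extracted from the response and that JSON `null` is passed as the literal `null`. `remaining_minor_units` is a hypothetical helper, not part of the API.

```bash
# Hypothetical helper: prints the remaining headroom in minor units.
# $1 = spend_summary.amount (assumed to be the literal "null" when no limit applies)
# $2 = spend_summary.period_to_date_spend
remaining_minor_units() {
  local amount="$1" spent="$2"
  if [ "$amount" = "null" ]; then
    echo "no limit"
    return 0
  fi
  # awk handles the fractional part; clamp at zero if spend exceeds the limit.
  LC_ALL=C awk -v a="$amount" -v s="$spent" \
    'BEGIN { r = a - s; if (r < 0) r = 0; printf "%.3f\n", r }'
}

remaining_minor_units 50000 12050.5   # 37949.500
remaining_minor_units null 12050.5    # no limit
```

Because `period_to_date_spend` reads as `"0"` when the reading is unavailable, a result equal to the full limit may overstate the real headroom.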

#### Example

```bash
curl https://api.anthropic.com/v1/organizations/spend_limit_increase_requests/$SPEND_LIMIT_INCREASE_REQUEST_ID \
    -H 'anthropic-version: 2026-10-21' \
    -H "Authorization: Bearer $ANTHROPIC_API_KEY"
```

##### Response (200)

```json
{
  "id": "id",
  "actor": {
    "deleted": true,
    "email_address": "email_address",
    "name": "name",
    "type": "user_actor",
    "user_id": "user_01WxYzAbCdEfGhJkMnPqRsTu"
  },
  "created_at": "2019-12-27T18:11:19.117Z",
  "period": "daily",
  "resolution": {
    "type": "decision"
  },
  "resolved_at": "2019-12-27T18:11:19.117Z",
  "resolved_by": {
    "deleted": true,
    "email_address": "email_address",
    "name": "name",
    "type": "user_actor",
    "user_id": "user_01WxYzAbCdEfGhJkMnPqRsTu"
  },
  "spend_summary": {
    "actor": {
      "deleted": true,
      "email_address": "email_address",
      "name": "name",
      "type": "user_actor",
      "user_id": "user_01WxYzAbCdEfGhJkMnPqRsTu"
    },
    "amount": "50000",
    "auto_raise": {
      "expires_at": "2019-12-27T18:11:19.117Z",
      "reverts_to": {
        "amount": "50000",
        "type": "amount"
      },
      "spend_limit_increase_request_id": "spend_limit_increase_request_id"
    },
    "currency": "USD",
    "period": "daily",
    "period_to_date_spend": "12050.5",
    "scope": {
      "type": "user",
      "user_id": "user_01WxYzAbCdEfGhJkMnPqRsTu"
    },
    "source": {
      "type": "user",
      "user_id": "user_01WxYzAbCdEfGhJkMnPqRsTu"
    },
    "spend_limit_id": "spend_limit_id"
  },
  "status": "approved",
  "type": "spend_limit_increase_request"
}
```
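
`auto_raise.reverts_to` is a tagged union, and only the `amount` variant carries an `amount` field. A minimal sketch of branching on the tag, assuming the caller has already extracted `type` and `amount` from the response; `describe_revert` and its messages are hypothetical.

```bash
# Hypothetical helper: describes what reverting an automatic raise will do.
# $1 = reverts_to.type, $2 = reverts_to.amount (only used for the "amount" variant)
describe_revert() {
  case "$1" in
    amount)    echo "restores the earlier per-user limit of $2 minor units" ;;
    inherited) echo "removes the per-user limit; any inherited limit applies again" ;;
    *)         echo "unknown reverts_to type: $1" >&2; return 1 ;;
  esac
}

describe_revert amount 50000   # restores the earlier per-user limit of 50000 minor units
```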

### Approve Spend Limit Increase Request

**POST** `/v1/organizations/spend_limit_increase_requests/{spend_limit_increase_request_id}/approve`

Approve a pending spend limit increase request.

Writes a per-user spend limit at `amount` for the requester and
transitions the request to `approved`. `period` defaults to the period
the member was blocked on. Anthropic emails the requester unless
`suppress_notification` is set.
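
A minimal sketch of an approval that relies on both behaviors: it omits `period` so the default applies, and it suppresses the email. It assumes that setting `suppress_notification` means sending `true`; `approve_quietly` is a hypothetical wrapper name.

```bash
# Hypothetical wrapper around the approve endpoint.
# $1 = spend limit increase request ID, $2 = new limit in minor units
approve_quietly() {
  local request_id="$1" amount="$2"
  # No "period" in the body, so it defaults to the period the member was blocked on.
  # Assumption: "suppress_notification": true is what skips the email.
  curl -sS "https://api.anthropic.com/v1/organizations/spend_limit_increase_requests/$request_id/approve" \
      -H 'Content-Type: application/json' \
      -H 'anthropic-version: 2026-10-21' \
      -H "Authorization: Bearer $ANTHROPIC_API_KEY" \
      -d "{\"amount\": \"$amount\", \"suppress_notification\": true}"
}

# Usage: approve_quietly "$SPEND_LIMIT_INCREASE_REQUEST_ID" 50000
```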

#### Path parameters

- `spend_limit_increase_request_id: string`

  ID of the spend limit increase request.

#### Headers

- `"anthropic-version": optional string`

  The version of the Claude API you want to use.

  Read more about versioning and our version history [here](https://platform.claude.com/docs/en/api/versioning?sdk=http).

#### Body parameters

- `amount: string`

  New per-user spend limit, as a non-negative integer decimal string in the minor unit of the organization's billing currency (cents for USD): `"50000"` is $500.00.

- `period: optional BetaSpendLimitPeriod or null`

  Period the new limit applies to. Defaults to the period the member was blocked on.

  - `"daily"`

  - `"monthly"`

  - `"weekly"`

- `suppress_notification: optional boolean`

  When set, Anthropic does not email the requester.
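
Since `amount` is sent in minor units, a value such as $500.00 has to be converted first. A minimal sketch using string manipulation rather than floating point, assuming a currency with two decimal places such as USD; `to_minor_units` is a hypothetical helper.

```bash
# Hypothetical helper: converts a major-unit amount ("500.00") to minor units ("50000").
# Assumption: the billing currency has two decimal places, as USD does.
to_minor_units() {
  local whole frac digits
  case "$1" in
    '')   echo "empty amount" >&2; return 1 ;;
    *.??) whole="${1%.*}"; frac="${1#*.}" ;;
    *.?)  whole="${1%.*}"; frac="${1#*.}0" ;;
    *)    whole="$1";      frac="00" ;;
  esac
  digits="$whole$frac"
  # Reject signs, extra decimal places, and any other non-digit input.
  case "$digits" in
    *[!0-9]*) echo "invalid amount: $1" >&2; return 1 ;;
  esac
  # Strip leading zeros, keeping "0" for a zero amount.
  digits=$(printf '%s' "$digits" | sed 's/^0*//')
  printf '%s\n' "${digits:-0}"
}

to_minor_units 500.00   # 50000
to_minor_units 0.5      # 50
```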

#### Returns

- `type: "spend_limit_increase_request"`

  default: spend_limit_increase_request

- `id: string`

- `actor: BetaSpendLimitIncreaseRequestActor`

  Who submitted the increase request.

  - `BetaSpendLimitUserActor object`

    A user within the organization. `name` and `email_address` are
    null when the underlying account is unavailable or has been deleted;
    `deleted` is true only for deleted accounts.

    - `type: "user_actor"`

      Actor type. Always `user_actor`.

      default: user_actor

    - `deleted: boolean`

      True only when the underlying account has been deleted.

      default: false

    - `email_address: string or null`

      The user's email address. Null when the account is unavailable or has been deleted.

    - `name: string or null`

      The user's current display name. Null when the account is unavailable, has been deleted, or has no name set.

    - `user_id: string`

      Tagged ID of the user.

  - `BetaSpendLimitScopedAPIKeyActor object`

    A scoped Admin API key acting on behalf of the organization.

    - `type: "scoped_api_key_actor"`

      default: scoped_api_key_actor

    - `scoped_api_key_id: string`

- `created_at: string`

  format: date-time

- `period: BetaSpendLimitPeriod`

  - `"daily"`

  - `"monthly"`

  - `"weekly"`

- `resolution: BetaSpendLimitIncreaseRequestResolution or null`

  How the request was resolved, or `null` while it is pending.

  - `BetaSpendLimitIncreaseRequestDecisionResolution object`

    The request was resolved in some way other than automatic approval: an
    approve or deny call to this API, an admin's action in claude.ai, or an
    action by Anthropic.

    - `type: "decision"`

      Always `decision` for this variant.

      default: decision

  - `BetaSpendLimitIncreaseRequestAutoApprovalResolution object`

    The request was approved automatically under the organization's
    auto-approval setting. The member's per-user limit for the request's
    `period` was raised by a fixed amount for the rest of that period. While
    the raise is in place, that limit's `auto_raise` field says when it
    expires.

    - `type: "auto_approval"`

      Always `auto_approval` for this variant.

      default: auto_approval

    - `amount: string`

      The per-user limit the approval set, as a non-negative integer decimal string in the minor unit of `currency`.

    - `currency: string`

      ISO 4217 code of the currency of `amount` and `increase_amount`.

    - `increase_amount: string`

      The amount the approval added to the limit that blocked the member, as a non-negative integer decimal string in the minor unit of `currency`.

- `resolved_at: string or null`

  format: date-time

- `resolved_by: BetaSpendLimitIncreaseRequestResolvedBy or null`

  Who approved or denied the increase request.

  - `BetaSpendLimitUserActor object`

    A user within the organization. `name` and `email_address` are
    null when the underlying account is unavailable or has been deleted;
    `deleted` is true only for deleted accounts.

  - `BetaSpendLimitScopedAPIKeyActor object`

    A scoped Admin API key acting on behalf of the organization.

- `spend_limit: BetaSpendLimit or null`

  A configured spend limit: a cap on metered spend for one scope and period.

  - `type: "spend_limit"`

    Object type. Always `spend_limit`.

    default: spend_limit

  - `id: string`

    Unique tagged ID of the spend limit (`spl_...`).

  - `amount: string or null`

    Limit amount as a non-negative integer decimal string in the minor unit of `currency` (cents for USD): `"50000"` is $500.00. `null` means no numeric cap is configured at this scope; see the effective-limit report (`GET /spend_limits/effective`) for whether a limit applies.

  - `auto_raise: BetaSpendLimitAutoRaise or null`

    Read-only. The automatic raise on this limit, or `null` if it has none. Only a Claude Enterprise member's per-user limit can have one. The raise is set when the member's spend-limit increase request is approved automatically, and Anthropic reverts the limit some time after the raise's `expires_at`.

    Setting the limit to a different amount before the revert, through this API or in claude.ai, ends the raise permanently: this field becomes `null` and the limit is not reverted, even if a later write sets the raised amount again. Setting the same amount leaves the raise in place, and the limit still reverts. An automatic approval in a later period can start a new raise on the same limit.

    - `expires_at: string`

      RFC 3339 datetime at which the raise expires: the start of the limit's next period. The limit keeps the raised amount until Anthropic reverts it some time later, so this can be in the past.

      format: date-time

    - `reverts_to: BetaSpendLimitAutoRaiseRevertsTo`

      What the revert does: restore the member's earlier per-user amount, or remove this limit so an inherited one applies again.

      - `BetaSpendLimitAutoRaiseRevertsToAmount object`

        The member had a per-user limit before the raise. The revert restores
        this amount.

        - `type: "amount"`

          Always `amount` for this variant.

          default: amount

        - `amount: string`

          The per-user limit the member had before the raise, as a non-negative integer decimal string in the minor unit of the limit's `currency`.

      - `BetaSpendLimitAutoRaiseRevertsToInherited object`

        The member had no per-user limit for this period before the raise. The
        revert removes this limit, and any inherited limit applies again.

        - `type: "inherited"`

          Always `inherited` for this variant.

          default: inherited

    - `spend_limit_increase_request_id: string`

      Tagged ID (`slir_...`) of the spend-limit increase request whose automatic approval set this limit.

  - `created_at: string`

    RFC 3339 datetime at which the spend limit was created.

    format: date-time

  - `currency: string`

    ISO 4217 code of the organization's billing currency; the unit for `amount`.

  - `is_enabled: boolean`

    Read-only. `false` when extra usage is switched off for this organization (`organization` limit); `amount` is kept and applies again when it's switched back on. Always `true` for other limits.

  - `period: BetaSpendLimitPeriod`

    Length of the window the limit resets over. `amount` caps spend within each period.

  - `scope: BetaSpendLimitUserScope or BetaSpendLimitSeatTierScope or BetaSpendLimitRBACGroupScope or 4 more`

    What the limit applies to. A tagged union on `type`; each variant carries the identifier for its scope.

    - `BetaSpendLimitUserScope object`

      Scope selecting a single member of the organization.

      - `type: "user"`

        Scope type. Always `user` for this scope.

        default: user

      - `user_id: string`

        Tagged ID of the member the spend limit applies to.

    - `BetaSpendLimitSeatTierScope object`

      - `type: "seat_tier"`

        default: seat_tier

      - `seat_tier: string`

    - `BetaSpendLimitRBACGroupScope object`

      - `type: "rbac_group"`

        default: rbac_group

      - `rbac_group_id: string`

    - `BetaSpendLimitOrganizationServiceScope object`

      - `type: "organization_service"`

        default: organization_service

      - `service: string`

    - `BetaSpendLimitOrganizationScope object`

      - `type: "organization"`

        default: organization

    - `BetaSpendLimitWorkspaceScope object`

      Scope selecting one workspace of a Claude Console organization.

      - `type: "workspace"`

        Scope type. Always `workspace` for this scope.

        default: workspace

      - `workspace_id: string`

        Tagged ID of the workspace the spend limit applies to.

    - `BetaSpendLimitUsageTierScope object`

      Scope of the monthly spend cap Anthropic sets for a Claude Console
      organization from its usage tier, or a higher cap Anthropic granted the
      organization. Read-only; the limit's `created_at` and `updated_at` are the
      organization's creation time, so `amount` can change while `updated_at` stays
      the same.

      - `type: "usage_tier"`

        Scope type. Always `usage_tier` for this scope.

        default: usage_tier

  - `updated_at: string`

    RFC 3339 datetime at which the spend limit was last modified.

    format: date-time

- `spend_summary: BetaSpendSummary or null`

  Per-member effective-limit report row (`GET /spend_limits/effective`).

  - `actor: BetaSpendLimitUserActor or BetaSpendLimitScopedAPIKeyActor`

    - `BetaSpendLimitUserActor object`

      A user within the organization. `name` and `email_address` are
      null when the underlying account is unavailable or has been deleted;
      `deleted` is true only for deleted accounts.

    - `BetaSpendLimitScopedAPIKeyActor object`

      A scoped Admin API key acting on behalf of the organization.

  - `amount: string or null`

    Effective limit amount as a non-negative integer decimal string in the minor unit of `currency` (cents for USD). `null` means no limit applies for this row's `period`. Each period resolves independently, so another period may still cap this member.

  - `auto_raise: BetaSpendLimitAutoRaise or null`

    The `auto_raise` of the limit that `spend_limit_id` identifies: `null` unless `source` is the member's own per-user limit (type `user`) and that limit has an automatic raise.

  - `currency: string`

    ISO 4217 code of the organization's billing currency; the unit for `amount` and `period_to_date_spend`.

  - `period: BetaSpendLimitPeriod`

    Period this row's effective limit and spend are reported for.

  - `period_to_date_spend: string`

    The member's spend so far in the current period, as a non-negative decimal string in the minor unit of `currency` (cents for USD). Metered usage is not rounded to whole cents, so the value may carry up to three decimal places of fractional minor units (e.g. `"12050.5"`). Reads as `"0"` when the spend reading is temporarily unavailable.

  - `scope: BetaSpendLimitUserScope or BetaSpendLimitSeatTierScope or BetaSpendLimitRBACGroupScope or 4 more`

    - `BetaSpendLimitUserScope object`

      Scope selecting a single member of the organization.

    - `BetaSpendLimitSeatTierScope object`

    - `BetaSpendLimitRBACGroupScope object`

    - `BetaSpendLimitOrganizationServiceScope object`

    - `BetaSpendLimitOrganizationScope object`

    - `BetaSpendLimitWorkspaceScope object`

      Scope selecting one workspace of a Claude Console organization.

    - `BetaSpendLimitUsageTierScope object`

      Scope of the monthly spend cap Anthropic sets for a Claude Console
      organization from its usage tier, or a higher cap Anthropic granted the
      organization. Read-only; the limit's `created_at` and `updated_at` are the
      organization's creation time, so `amount` can change while `updated_at` stays
      the same.

  - `source: BetaSpendLimitUserScope or BetaSpendLimitSeatTierScope or BetaSpendLimitRBACGroupScope or 4 more`

    - `BetaSpendLimitUserScope object`

      Scope selecting a single member of the organization.

    - `BetaSpendLimitSeatTierScope object`

    - `BetaSpendLimitRBACGroupScope object`

    - `BetaSpendLimitOrganizationServiceScope object`

    - `BetaSpendLimitOrganizationScope object`

    - `BetaSpendLimitWorkspaceScope object`

      Scope selecting one workspace of a Claude Console organization.

    - `BetaSpendLimitUsageTierScope object`

      Scope of the monthly spend cap Anthropic sets for a Claude Console
      organization from its usage tier, or a higher cap Anthropic granted the
      organization. Read-only; the limit's `created_at` and `updated_at` are the
      organization's creation time, so `amount` can change while `updated_at` stays
      the same.

  - `spend_limit_id: string`

- `status: BetaSpendLimitIncreaseRequestStatus`

  - `"approved"`

  - `"denied"`

  - `"pending"`
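
The `spend_limit.auto_raise` rule depends on the whole sequence of writes made before the revert, not only the last one. A minimal client-side model of that rule; `raise_state` is a hypothetical helper, and the server remains the source of truth.

```bash
# Hypothetical model of the auto_raise rule.
# $1 = raised amount; remaining arguments = amounts written before the revert, in order.
# Amounts are non-negative integer decimal strings, so compare them as numbers.
raise_state() {
  local raised="$1" amount
  shift
  for amount in "$@"; do
    if [ "$amount" -ne "$raised" ]; then
      # Any different amount ends the raise; later writes cannot restore it.
      echo "ended"
      return 0
    fi
  done
  echo "kept"
}

raise_state 60000 60000         # kept
raise_state 60000 55000 60000   # ended
```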

#### Errors

Any method can also return the general [HTTP errors](https://platform.claude.com/docs/en/api/errors?sdk=http).

Each code below is the value of `error.details.error_code` in the response body.

- `sandbox_egress_restricted` (HTTP status 403)

  The request came from a Claude sandbox with restricted network access, which is not allowed to make this request. Send it from outside the sandbox, or from a sandbox with unrestricted network access.
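
A minimal sketch of telling this error apart from other 403 responses. It uses a plain text match on `error_code` instead of a JSON parser, and the sample body is trimmed to the `error.details.error_code` path; `is_sandbox_restricted` is a hypothetical helper.

```bash
# Hypothetical helper: succeeds only for a 403 carrying sandbox_egress_restricted.
# $1 = HTTP status code, $2 = response body
# Assumption: a text match is enough; a JSON parser would check the exact path.
is_sandbox_restricted() {
  local http_status="$1" body="$2"
  [ "$http_status" = "403" ] &&
    printf '%s' "$body" |
    grep -Eq '"error_code"[[:space:]]*:[[:space:]]*"sandbox_egress_restricted"'
}

# Sample body reduced to the documented path; real responses carry more fields.
sample_body='{"error": {"details": {"error_code": "sandbox_egress_restricted"}}}'
if is_sandbox_restricted 403 "$sample_body"; then
  echo "resend from outside the restricted sandbox"
fi
```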

#### Example

```bash
curl https://api.anthropic.com/v1/organizations/spend_limit_increase_requests/$SPEND_LIMIT_INCREASE_REQUEST_ID/approve \
    -H 'Content-Type: application/json' \
    -H 'anthropic-version: 2026-10-21' \
    -H "Authorization: Bearer $ANTHROPIC_API_KEY" \
    -d '{
          "amount": "50000",
          "period": "monthly"
        }'
```

##### Response (200)

```json
{
  "id": "id",
  "actor": {
    "deleted": true,
    "email_address": "email_address",
    "name": "name",
    "type": "user_actor",
    "user_id": "user_01WxYzAbCdEfGhJkMnPqRsTu"
  },
  "created_at": "2019-12-27T18:11:19.117Z",
  "period": "daily",
  "resolution": {
    "type": "decision"
  },
  "resolved_at": "2019-12-27T18:11:19.117Z",
  "resolved_by": {
    "deleted": true,
    "email_address": "email_address",
    "name": "name",
    "type": "user_actor",
    "user_id": "user_01WxYzAbCdEfGhJkMnPqRsTu"
  },
  "spend_limit": {
    "id": "id",
    "amount": "50000",
    "auto_raise": {
      "expires_at": "2019-12-27T18:11:19.117Z",
      "reverts_to": {
        "amount": "50000",
        "type": "amount"
      },
      "spend_limit_increase_request_id": "spend_limit_increase_request_id"
    },
    "created_at": "2019-12-27T18:11:19.117Z",
    "currency": "USD",
    "is_enabled": true,
    "period": "daily",
    "scope": {
      "type": "user",
      "user_id": "user_01WxYzAbCdEfGhJkMnPqRsTu"
    },
    "type": "spend_limit",
    "updated_at": "2019-12-27T18:11:19.117Z"
  },
  "spend_summary": {
    "actor": {
      "deleted": true,
      "email_address": "email_address",
      "name": "name",
      "type": "user_actor",
      "user_id": "user_01WxYzAbCdEfGhJkMnPqRsTu"
    },
    "amount": "50000",
    "auto_raise": {
      "expires_at": "2019-12-27T18:11:19.117Z",
      "reverts_to": {
        "amount": "50000",
        "type": "amount"
      },
      "spend_limit_increase_request_id": "spend_limit_increase_request_id"
    },
    "currency": "USD",
    "period": "daily",
    "period_to_date_spend": "12050.5",
    "scope": {
      "type": "user",
      "user_id": "user_01WxYzAbCdEfGhJkMnPqRsTu"
    },
    "source": {
      "type": "user",
      "user_id": "user_01WxYzAbCdEfGhJkMnPqRsTu"
    },
    "spend_limit_id": "spend_limit_id"
  },
  "status": "approved",
  "type": "spend_limit_increase_request"
}
```
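
`actor` and `resolved_by` can be a user or a scoped Admin API key, and a user's `name` and `email_address` can be null. A minimal sketch of picking a display label, assuming the fields were already extracted with JSON `null` passed as the literal `null`; `actor_label`, its fallback order, and the sample email address are hypothetical.

```bash
# Hypothetical helper: picks a display label for an actor.
# $1 = type, $2 = user_id or scoped_api_key_id, $3 = name, $4 = email_address, $5 = deleted
# Assumption: JSON null is passed as the literal "null".
actor_label() {
  local kind="$1" id="$2" name="${3:-null}" email="${4:-null}" deleted="${5:-false}"
  if [ "$kind" = "scoped_api_key_actor" ]; then
    printf 'Admin API key %s\n' "$id"
  elif [ "$deleted" = "true" ]; then
    printf 'deleted user %s\n' "$id"
  elif [ "$name" != "null" ]; then
    printf '%s\n' "$name"
  elif [ "$email" != "null" ]; then
    # The account exists but has no name set.
    printf '%s\n' "$email"
  else
    # Both fields are null and the account is not deleted, so it is unavailable.
    printf 'unavailable user %s\n' "$id"
  fi
}

actor_label user_actor user_01WxYzAbCdEfGhJkMnPqRsTu null member@example.com false   # member@example.com
```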

### Deny Spend Limit Increase Request

**POST** `/v1/organizations/spend_limit_increase_requests/{spend_limit_increase_request_id}/deny`

Deny a pending spend limit increase request.

Denying an already-`denied` request is idempotent; denying an
already-`approved` request returns 400. Anthropic emails the requester unless
`suppress_notification` is set.
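
A minimal sketch of handling both outcomes by status code. It assumes a repeated deny returns 200 like the first call, and it treats a 400 as only possibly meaning "already approved", since other invalid requests may return 400 too; `deny_request` is a hypothetical wrapper name.

```bash
# Hypothetical wrapper around the deny endpoint. $1 = spend limit increase request ID
deny_request() {
  local request_id="$1" code
  # Discard the body and keep only the HTTP status code.
  code=$(curl -sS -o /dev/null -w '%{http_code}' \
      "https://api.anthropic.com/v1/organizations/spend_limit_increase_requests/$request_id/deny" \
      -H 'Content-Type: application/json' \
      -H 'anthropic-version: 2026-10-21' \
      -H "Authorization: Bearer $ANTHROPIC_API_KEY" \
      -d '{}')
  case "$code" in
    # Assumption: denying an already-denied request also returns 200.
    200) echo "denied" ;;
    400) echo "400: the request may already be approved" >&2; return 1 ;;
    *)   echo "unexpected status: $code" >&2; return 1 ;;
  esac
}

# Usage: deny_request "$SPEND_LIMIT_INCREASE_REQUEST_ID"
```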

#### Path parameters

- `spend_limit_increase_request_id: string`

  ID of the spend limit increase request.

#### Headers

- `"anthropic-version": optional string`

  The version of the Claude API you want to use.

  Read more about versioning and our version history [here](https://platform.claude.com/docs/en/api/versioning?sdk=http).

#### Body parameters

- `suppress_notification: optional boolean`

  When set, Anthropic does not email the requester.

#### Returns

- `BetaSpendLimitIncreaseRequest object`

  - `type: "spend_limit_increase_request"`

    default: spend_limit_increase_request

  - `id: string`

  - `actor: BetaSpendLimitIncreaseRequestActor`

    Who submitted the increase request.

    - `BetaSpendLimitUserActor object`

      A user within the organization. `name` and `email_address` are
      null when the underlying account is unavailable or has been deleted;
      `deleted` is true only for deleted accounts.

      - `type: "user_actor"`

        Actor type. Always `user_actor`.

        default: user_actor

      - `deleted: boolean`

        True only when the underlying account has been deleted.

        default: false

      - `email_address: string or null`

        The user's email address. Null when the account is unavailable or has been deleted.

      - `name: string or null`

        The user's current display name. Null when the account is unavailable, has been deleted, or has no name set.

      - `user_id: string`

        Tagged ID of the user.

    - `BetaSpendLimitScopedAPIKeyActor object`

      A scoped Admin API key acting on behalf of the organization.

      - `type: "scoped_api_key_actor"`

        default: scoped_api_key_actor

      - `scoped_api_key_id: string`

  - `created_at: string`

    format: date-time

  - `period: BetaSpendLimitPeriod`

    - `"daily"`

    - `"monthly"`

    - `"weekly"`

  - `resolution: BetaSpendLimitIncreaseRequestResolution or null`

    How the request was resolved, or `null` while it is pending.

    - `BetaSpendLimitIncreaseRequestDecisionResolution object`

      The request was resolved in some way other than automatic approval: an
      approve or deny call to this API, an admin's action in claude.ai, or an
      action by Anthropic.

      - `type: "decision"`

        Always `decision` for this variant.

        default: decision

    - `BetaSpendLimitIncreaseRequestAutoApprovalResolution object`

      The request was approved automatically under the organization's
      auto-approval setting. The member's per-user limit for the request's
      `period` was raised by a fixed amount for the rest of that period. While
      the raise is in place, that limit's `auto_raise` field says when it
      expires.

      - `type: "auto_approval"`

        Always `auto_approval` for this variant.

        default: auto_approval

      - `amount: string`

        The per-user limit the approval set, as a non-negative integer decimal string in the minor unit of `currency`.

      - `currency: string`

        ISO 4217 code of the currency of `amount` and `increase_amount`.

      - `increase_amount: string`

        The amount the approval added to the limit that blocked the member, as a non-negative integer decimal string in the minor unit of `currency`.

  - `resolved_at: string or null`

    format: date-time

  - `resolved_by: BetaSpendLimitIncreaseRequestResolvedBy or null`

    Who approved or denied the increase request.

    - `BetaSpendLimitUserActor object`

      A user within the organization. `name` and `email_address` are
      null when the underlying account is unavailable or has been deleted;
      `deleted` is true only for deleted accounts.

    - `BetaSpendLimitScopedAPIKeyActor object`

      A scoped Admin API key acting on behalf of the organization.

  - `spend_summary: BetaSpendSummary or null`

    Per-member effective-limit report row (`GET /spend_limits/effective`).

    - `actor: BetaSpendLimitUserActor or BetaSpendLimitScopedAPIKeyActor`

      - `BetaSpendLimitUserActor object`

        A user within the organization. `name` and `email_address` are
        null when the underlying account is unavailable or has been deleted;
        `deleted` is true only for deleted accounts.

      - `BetaSpendLimitScopedAPIKeyActor object`

        A scoped Admin API key acting on behalf of the organization.

    - `amount: string or null`

      Effective limit amount as a non-negative integer decimal string in the minor unit of `currency` (cents for USD). `null` means no limit applies for this row's `period`. Each period resolves independently, so another period may still cap this member.

    - `auto_raise: BetaSpendLimitAutoRaise or null`

      The `auto_raise` of the limit that `spend_limit_id` identifies: `null` unless `source` is the member's own per-user limit (type `user`) and that limit has an automatic raise.

      - `expires_at: string`

        RFC 3339 datetime at which the raise expires: the start of the limit's next period. The limit keeps the raised amount until Anthropic reverts it some time later, so this can be in the past.

        format: date-time

      - `reverts_to: BetaSpendLimitAutoRaiseRevertsTo`

        What the revert does: restore the member's earlier per-user amount, or remove this limit so an inherited one applies again.

        - `BetaSpendLimitAutoRaiseRevertsToAmount object`

          The member had a per-user limit before the raise. The revert restores
          this amount.

          - `type: "amount"`

            Always `amount` for this variant.

            default: amount

          - `amount: string`

            The per-user limit the member had before the raise, as a non-negative integer decimal string in the minor unit of the limit's `currency`.

        - `BetaSpendLimitAutoRaiseRevertsToInherited object`

          The member had no per-user limit for this period before the raise. The
          revert removes this limit, and any inherited limit applies again.

          - `type: "inherited"`

            Always `inherited` for this variant.

            default: inherited

      - `spend_limit_increase_request_id: string`

        Tagged ID (`slir_...`) of the spend-limit increase request whose automatic approval set this limit.

    - `currency: string`

      ISO 4217 code of the organization's billing currency; the unit for `amount` and `period_to_date_spend`.

    - `period: BetaSpendLimitPeriod`

      Period this row's effective limit and spend are reported for.

    - `period_to_date_spend: string`

      The member's spend so far in the current period, as a non-negative decimal string in the minor unit of `currency` (cents for USD). Metered usage is not rounded to whole cents, so the value may carry up to three decimal places of fractional minor units (e.g. `"12050.5"`). Reads as `"0"` when the spend reading is temporarily unavailable.

    - `scope: BetaSpendLimitUserScope or BetaSpendLimitSeatTierScope or BetaSpendLimitRBACGroupScope or 4 more`

      - `BetaSpendLimitUserScope object`

        Scope selecting a single member of the organization.

        - `type: "user"`

          Scope type. Always `user` for this scope.

          default: user

        - `user_id: string`

          Tagged ID of the member the spend limit applies to.

      - `BetaSpendLimitSeatTierScope object`

        - `type: "seat_tier"`

          default: seat_tier

        - `seat_tier: string`

      - `BetaSpendLimitRBACGroupScope object`

        - `type: "rbac_group"`

          default: rbac_group

        - `rbac_group_id: string`

      - `BetaSpendLimitOrganizationServiceScope object`

        - `type: "organization_service"`

          default: organization_service

        - `service: string`

      - `BetaSpendLimitOrganizationScope object`

        - `type: "organization"`

          default: organization

      - `BetaSpendLimitWorkspaceScope object`

        Scope selecting one workspace of a Claude Console organization.

        - `type: "workspace"`

          Scope type. Always `workspace` for this scope.

          default: workspace

        - `workspace_id: string`

          Tagged ID of the workspace the spend limit applies to.

      - `BetaSpendLimitUsageTierScope object`

        Scope of the monthly spend cap Anthropic sets for a Claude Console
        organization from its usage tier, or a higher cap Anthropic granted the
        organization. Read-only; the limit's `created_at` and `updated_at` are the
        organization's creation time, so `amount` can change while `updated_at` stays
        the same.

        - `type: "usage_tier"`

          Scope type. Always `usage_tier` for this scope.

          default: usage_tier

    - `source: BetaSpendLimitUserScope or BetaSpendLimitSeatTierScope or BetaSpendLimitRBACGroupScope or 4 more`

      - `BetaSpendLimitUserScope object`

        Scope selecting a single member of the organization.

      - `BetaSpendLimitSeatTierScope object`

      - `BetaSpendLimitRBACGroupScope object`

      - `BetaSpendLimitOrganizationServiceScope object`

      - `BetaSpendLimitOrganizationScope object`

      - `BetaSpendLimitWorkspaceScope object`

        Scope selecting one workspace of a Claude Console organization.

      - `BetaSpendLimitUsageTierScope object`

        Scope of the monthly spend cap Anthropic sets for a Claude Console
        organization from its usage tier, or a higher cap Anthropic granted the
        organization. Read-only; the limit's `created_at` and `updated_at` are the
        organization's creation time, so `amount` can change while `updated_at` stays
        the same.

    - `spend_limit_id: string`

  - `status: BetaSpendLimitIncreaseRequestStatus`

    - `"approved"`

    - `"denied"`

    - `"pending"`
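
`resolution` has three shapes: `null` while pending, `decision`, and `auto_approval`. A minimal sketch of summarizing it, assuming the earlier limit can be inferred as `amount` minus `increase_amount` and that both are integers without leading zeros; `describe_resolution` and the sample amounts are hypothetical.

```bash
# Hypothetical helper: summarizes the resolution object.
# $1 = resolution.type (or "null"), $2 = amount, $3 = increase_amount, $4 = currency
describe_resolution() {
  case "$1" in
    null)     echo "pending" ;;
    decision) echo "resolved by decision" ;;
    auto_approval)
      # Assumption: the limit that blocked the member equals amount - increase_amount.
      echo "auto-approved: $(( $2 - $3 )) -> $2 ($4 minor units)" ;;
    *)        echo "unknown resolution type: $1" >&2; return 1 ;;
  esac
}

describe_resolution auto_approval 60000 10000 USD   # auto-approved: 50000 -> 60000 (USD minor units)
```

A `decision` resolution covers both approvals and denials, so `status` is what tells them apart.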

#### Errors

Any method can also return the general [HTTP errors](https://platform.claude.com/docs/en/api/errors?sdk=http).

Each code below is the value of `error.details.error_code` in the response body.

- `sandbox_egress_restricted` (HTTP status 403)

  The request came from a Claude sandbox with restricted network access, which is not allowed to make this request. Send it from outside the sandbox, or from a sandbox with unrestricted network access.

#### Example

```bash
curl https://api.anthropic.com/v1/organizations/spend_limit_increase_requests/$SPEND_LIMIT_INCREASE_REQUEST_ID/deny \
    -H 'Content-Type: application/json' \
    -H 'anthropic-version: 2026-10-21' \
    -H "Authorization: Bearer $ANTHROPIC_API_KEY" \
    -d '{}'
```

##### Response (200)

```json
{
  "id": "id",
  "actor": {
    "deleted": true,
    "email_address": "email_address",
    "name": "name",
    "type": "user_actor",
    "user_id": "user_01WxYzAbCdEfGhJkMnPqRsTu"
  },
  "created_at": "2019-12-27T18:11:19.117Z",
  "period": "daily",
  "resolution": {
    "type": "decision"
  },
  "resolved_at": "2019-12-27T18:11:19.117Z",
  "resolved_by": {
    "deleted": true,
    "email_address": "email_address",
    "name": "name",
    "type": "user_actor",
    "user_id": "user_01WxYzAbCdEfGhJkMnPqRsTu"
  },
  "spend_summary": {
    "actor": {
      "deleted": true,
      "email_address": "email_address",
      "name": "name",
      "type": "user_actor",
      "user_id": "user_01WxYzAbCdEfGhJkMnPqRsTu"
    },
    "amount": "50000",
    "auto_raise": {
      "expires_at": "2019-12-27T18:11:19.117Z",
      "reverts_to": {
        "amount": "50000",
        "type": "amount"
      },
      "spend_limit_increase_request_id": "spend_limit_increase_request_id"
    },
    "currency": "USD",
    "period": "daily",
    "period_to_date_spend": "12050.5",
    "scope": {
      "type": "user",
      "user_id": "user_01WxYzAbCdEfGhJkMnPqRsTu"
    },
    "source": {
      "type": "user",
      "user_id": "user_01WxYzAbCdEfGhJkMnPqRsTu"
    },
    "spend_limit_id": "spend_limit_id"
  },
  "status": "approved",
  "type": "spend_limit_increase_request"
}
```
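
A minimal sketch of reading `error.details.error_code` when this call fails. It assumes `jq` is installed and that error responses carry a top-level `error` object. The function name `deny_spend_request` and the fallback label `general_http_error` are hypothetical.

```bash
# Hypothetical helper: deny a spend limit increase request by ID ($1).
# Prints the request's status on success, or the error code on stderr.
deny_spend_request() {
  local body
  body=$(curl -sS "https://api.anthropic.com/v1/organizations/spend_limit_increase_requests/$1/deny" \
      -H 'Content-Type: application/json' \
      -H 'anthropic-version: 2026-10-21' \
      -H "Authorization: Bearer $ANTHROPIC_API_KEY" \
      -d '{}') || return 1

  # Assumption: a failed call returns a top-level "error" object.
  if printf '%s' "$body" | jq -e '.error' >/dev/null; then
    # General HTTP errors may have no error_code; use a made-up fallback label.
    printf '%s' "$body" | jq -r '.error.details.error_code // "general_http_error"' >&2
    return 1
  fi
  printf '%s' "$body" | jq -r '.status'
}
```

The sketch omits curl's `-f` flag on purpose, because `-f` discards the error body that holds the code.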

## Organization › RBAC Groups

### Create RBAC Group

**POST** `/v1/organizations/rbac_groups`

Create an RBAC Group in the Claude Enterprise tenant. Groups created via the API have source type `"direct"`.

The RBAC Groups API is available to Claude Enterprise organizations only.

#### Headers

- `"anthropic-version": optional string`

  The version of the Claude API you want to use.

  Read more about versioning and our version history [here](https://platform.claude.com/docs/en/api/versioning?sdk=http).

#### Body parameters

- `name: string`

  Name of the RBAC Group. Names are not required to be unique.

  minLength: 1, maxLength: 255

#### Returns

- `BetaRBACGroup object`

  - `type: "rbac_group"`

    Object type.

    For RBAC Groups, this is always `"rbac_group"`.

    default: rbac_group

  - `id: string`

    ID of the RBAC Group.

  - `created_at: string`

    RFC 3339 timestamp of when the RBAC Group was created.

    format: date-time

  - `name: string`

    Name of the RBAC Group. Names are not required to be unique.

  - `role_ids: array of string or null`

    RBAC Role IDs attached to this RBAC Group. Role attachment is managed in the admin settings and is read-only on this API. `null` means role data was temporarily unavailable, not that the group has no roles; retry the request to get the actual list.

  - `source_type: "direct" or "scim"`

    How the RBAC Group was created: `"direct"` for groups created directly (for example, in the organization's admin settings), `"scim"` for groups provisioned by the identity provider.

    - `"direct"`

    - `"scim"`

  - `updated_at: string`

    RFC 3339 timestamp of when the RBAC Group was last updated.

    format: date-time

#### Errors

Any method can also return the general [HTTP errors](https://platform.claude.com/docs/en/api/errors?sdk=http).

Each code below is the value of `error.details.error_code` in the response body.

- `sandbox_egress_restricted` (HTTP status 403)

  The request came from a Claude sandbox with restricted network access, and such a sandbox is not allowed to make this request. Send it from outside the sandbox, or from a sandbox with unrestricted network access.

#### Example

```bash
curl https://api.anthropic.com/v1/organizations/rbac_groups \
    -H 'Content-Type: application/json' \
    -H 'anthropic-version: 2026-10-21' \
    -H "Authorization: Bearer $ANTHROPIC_API_KEY" \
    -d '{
          "name": "Engineering"
        }'
```

##### Response (200)

```json
{
  "id": "rbac_group_012rppKaSVsmTo6NqRDXQXNF",
  "created_at": "2024-10-30T23:58:27.427722Z",
  "name": "Engineering",
  "role_ids": [
    "rbac_role_016J8xVtKpDq3Wy9ZmN2hR4s"
  ],
  "source_type": "direct",
  "type": "rbac_group",
  "updated_at": "2024-10-30T23:58:27.427722Z"
}
```
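
Because names need not be unique, the returned `id` is the value to store. One possible wrapper checks the 1 to 255 length limit, builds the body with proper JSON escaping, and prints the `id`. It assumes `jq` is installed; `create_rbac_group` is a hypothetical name.

```bash
# Hypothetical helper: create an RBAC Group named $1 and print its ID.
create_rbac_group() {
  local payload body
  # name has minLength 1 and maxLength 255.
  if ! jq -en --arg n "$1" '$n | length | . >= 1 and . <= 255' >/dev/null; then
    echo "name must be 1 to 255 characters" >&2
    return 1
  fi

  # Let jq escape quotes and other special characters in the name.
  payload=$(jq -cn --arg n "$1" '{name: $n}')
  body=$(curl -sSf https://api.anthropic.com/v1/organizations/rbac_groups \
      -H 'Content-Type: application/json' \
      -H 'anthropic-version: 2026-10-21' \
      -H "Authorization: Bearer $ANTHROPIC_API_KEY" \
      -d "$payload") || return 1
  printf '%s' "$body" | jq -r '.id'
}
```

For example, `RBAC_GROUP_ID=$(create_rbac_group "Engineering")` keeps the ID for later calls.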

### List RBAC Groups

**GET** `/v1/organizations/rbac_groups`

List RBAC Groups in the Claude Enterprise tenant.

The RBAC Groups API is available to Claude Enterprise organizations only.

#### Query parameters

- `limit: optional number`

  Number of items to return per page.

  Defaults to `20`. Ranges from `1` to `1000`.

  default: 20, minimum: 1, maximum: 1000

- `page: optional string`

  Optionally set to the `next_page` token from the previous response.

#### Headers

- `"anthropic-version": optional string`

  The version of the Claude API you want to use.

  Read more about versioning and our version history [here](https://platform.claude.com/docs/en/api/versioning?sdk=http).

#### Returns

- `data: array of BetaRBACGroup`

  - `type: "rbac_group"`

    Object type.

    For RBAC Groups, this is always `"rbac_group"`.

    default: rbac_group

  - `id: string`

    ID of the RBAC Group.

  - `created_at: string`

    RFC 3339 timestamp of when the RBAC Group was created.

    format: date-time

  - `name: string`

    Name of the RBAC Group. Names are not required to be unique.

  - `role_ids: array of string or null`

    RBAC Role IDs attached to this RBAC Group. Role attachment is managed in the admin settings and is read-only on this API. `null` means role data was temporarily unavailable, not that the group has no roles; retry the request to get the actual list.

  - `source_type: "direct" or "scim"`

    How the RBAC Group was created: `"direct"` for groups created directly (for example, in the organization's admin settings), `"scim"` for groups provisioned by the identity provider.

    - `"direct"`

    - `"scim"`

  - `updated_at: string`

    RFC 3339 timestamp of when the RBAC Group was last updated.

    format: date-time

- `has_more: boolean`

  Indicates whether there are more results beyond this page.

- `next_page: string or null`

  Token to pass as `page` in the next request to retrieve the next page of data.

#### Example

```bash
curl https://api.anthropic.com/v1/organizations/rbac_groups \
    -H 'anthropic-version: 2026-10-21' \
    -H "Authorization: Bearer $ANTHROPIC_API_KEY"
```

##### Response (200)

```json
{
  "data": [
    {
      "id": "rbac_group_012rppKaSVsmTo6NqRDXQXNF",
      "created_at": "2024-10-30T23:58:27.427722Z",
      "name": "Engineering",
      "role_ids": [
        "rbac_role_016J8xVtKpDq3Wy9ZmN2hR4s"
      ],
      "source_type": "direct",
      "type": "rbac_group",
      "updated_at": "2024-10-30T23:58:27.427722Z"
    }
  ],
  "has_more": false,
  "next_page": "eyJjdXJzb3IiOiAicmJhY19ncm91cF8wMSJ9"
}
```
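
To fetch every group, pass each `next_page` token back as `page` until `has_more` is false. A minimal sketch, assuming `jq` is installed; `list_all_rbac_groups` is a hypothetical name.

```bash
# Hypothetical helper: print every RBAC Group as one JSON object per line.
list_all_rbac_groups() {
  local page="" body
  while :; do
    # Send the page parameter only after the first request.
    if [ -n "$page" ]; then
      set -- --data-urlencode "page=$page"
    else
      set --
    fi

    # -G moves the --data-urlencode values into the query string.
    body=$(curl -sSf -G https://api.anthropic.com/v1/organizations/rbac_groups \
        --data-urlencode 'limit=1000' "$@" \
        -H 'anthropic-version: 2026-10-21' \
        -H "Authorization: Bearer $ANTHROPIC_API_KEY") || return 1
    printf '%s' "$body" | jq -c '.data[]'

    # Continue only when has_more is true and a token is present.
    page=$(printf '%s' "$body" | jq -r 'if .has_more then (.next_page // empty) else empty end')
    [ -n "$page" ] || break
  done
}
```

Setting `limit` to its maximum of `1000` keeps the number of requests low.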

### Get RBAC Group

**GET** `/v1/organizations/rbac_groups/{rbac_group_id}`

Retrieve an RBAC Group by ID.

The RBAC Groups API is available to Claude Enterprise organizations only.

#### Path parameters

- `rbac_group_id: string`

  ID of the RBAC Group.

#### Headers

- `"anthropic-version": optional string`

  The version of the Claude API you want to use.

  Read more about versioning and our version history [here](https://platform.claude.com/docs/en/api/versioning?sdk=http).

#### Returns

- `BetaRBACGroup object`

  - `type: "rbac_group"`

    Object type.

    For RBAC Groups, this is always `"rbac_group"`.

    default: rbac_group

  - `id: string`

    ID of the RBAC Group.

  - `created_at: string`

    RFC 3339 timestamp of when the RBAC Group was created.

    format: date-time

  - `name: string`

    Name of the RBAC Group. Names are not required to be unique.

  - `role_ids: array of string or null`

    RBAC Role IDs attached to this RBAC Group. Role attachment is managed in the admin settings and is read-only on this API. `null` means role data was temporarily unavailable, not that the group has no roles; retry the request to get the actual list.

  - `source_type: "direct" or "scim"`

    How the RBAC Group was created: `"direct"` for groups created directly (for example, in the organization's admin settings), `"scim"` for groups provisioned by the identity provider.

    - `"direct"`

    - `"scim"`

  - `updated_at: string`

    RFC 3339 timestamp of when the RBAC Group was last updated.

    format: date-time

#### Example

```bash
curl https://api.anthropic.com/v1/organizations/rbac_groups/$RBAC_GROUP_ID \
    -H 'anthropic-version: 2026-10-21' \
    -H "Authorization: Bearer $ANTHROPIC_API_KEY"
```

##### Response (200)

```json
{
  "id": "rbac_group_012rppKaSVsmTo6NqRDXQXNF",
  "created_at": "2024-10-30T23:58:27.427722Z",
  "name": "Engineering",
  "role_ids": [
    "rbac_role_016J8xVtKpDq3Wy9ZmN2hR4s"
  ],
  "source_type": "direct",
  "type": "rbac_group",
  "updated_at": "2024-10-30T23:58:27.427722Z"
}
```
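
A `null` value for `role_ids` calls for a retry, while `[]` is a real answer. One way to handle this is sketched here, assuming `jq` is installed. The function name `group_role_ids`, the three attempts, and the delays are illustrative choices, not API requirements.

```bash
# Hypothetical helper: print the role_ids array of RBAC Group $1.
group_role_ids() {
  local attempt body
  # Assumption: three attempts with a short, growing delay are enough.
  for attempt in 1 2 3; do
    body=$(curl -sSf "https://api.anthropic.com/v1/organizations/rbac_groups/$1" \
        -H 'anthropic-version: 2026-10-21' \
        -H "Authorization: Bearer $ANTHROPIC_API_KEY") || return 1

    # An empty array is a valid result; only null triggers a retry.
    if printf '%s' "$body" | jq -e '.role_ids != null' >/dev/null; then
      printf '%s' "$body" | jq -c '.role_ids'
      return 0
    fi
    if [ "$attempt" -lt 3 ]; then
      sleep "$attempt"
    fi
  done
  echo "role data still unavailable for $1" >&2
  return 1
}
```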

### Update RBAC Group

**POST** `/v1/organizations/rbac_groups/{rbac_group_id}`

Update an RBAC Group's name. Groups provisioned by an identity provider (source type `"scim"`) cannot be modified via the API.

The RBAC Groups API is available to Claude Enterprise organizations only.

#### Path parameters

- `rbac_group_id: string`

  ID of the RBAC Group.

#### Headers

- `"anthropic-version": optional string`

  The version of the Claude API you want to use.

  Read more about versioning and our version history [here](https://platform.claude.com/docs/en/api/versioning?sdk=http).

#### Body parameters

- `name: optional string or null`

  Name of the RBAC Group. Names are not required to be unique.

  minLength: 1, maxLength: 255

#### Returns

- `BetaRBACGroup object`

  - `type: "rbac_group"`

    Object type.

    For RBAC Groups, this is always `"rbac_group"`.

    default: rbac_group

  - `id: string`

    ID of the RBAC Group.

  - `created_at: string`

    RFC 3339 timestamp of when the RBAC Group was created.

    format: date-time

  - `name: string`

    Name of the RBAC Group. Names are not required to be unique.

  - `role_ids: array of string or null`

    RBAC Role IDs attached to this RBAC Group. Role attachment is managed in the admin settings and is read-only on this API. `null` means role data was temporarily unavailable, not that the group has no roles; retry the request to get the actual list.

  - `source_type: "direct" or "scim"`

    How the RBAC Group was created: `"direct"` for groups created directly (for example, in the organization's admin settings), `"scim"` for groups provisioned by the identity provider.

    - `"direct"`

    - `"scim"`

  - `updated_at: string`

    RFC 3339 timestamp of when the RBAC Group was last updated.

    format: date-time

#### Errors

Any method can also return the general [HTTP errors](https://platform.claude.com/docs/en/api/errors?sdk=http).

Each code below is the value of `error.details.error_code` in the response body.

- `sandbox_egress_restricted` (HTTP status 403)

  The request came from a Claude sandbox with restricted network access, and such a sandbox is not allowed to make this request. Send it from outside the sandbox, or from a sandbox with unrestricted network access.

#### Example

```bash
curl https://api.anthropic.com/v1/organizations/rbac_groups/$RBAC_GROUP_ID \
    -H 'Content-Type: application/json' \
    -H 'anthropic-version: 2026-10-21' \
    -H "Authorization: Bearer $ANTHROPIC_API_KEY" \
    -d '{
          "name": "Engineering"
        }'
```

##### Response (200)

```json
{
  "id": "rbac_group_012rppKaSVsmTo6NqRDXQXNF",
  "created_at": "2024-10-30T23:58:27.427722Z",
  "name": "Engineering",
  "role_ids": [
    "rbac_role_016J8xVtKpDq3Wy9ZmN2hR4s"
  ],
  "source_type": "direct",
  "type": "rbac_group",
  "updated_at": "2024-10-30T23:58:27.427722Z"
}
```
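
Since `"scim"` groups cannot be modified via the API, a script can read `source_type` before attempting a rename. A minimal sketch, assuming `jq` is installed; `rename_rbac_group` is a hypothetical name.

```bash
# Hypothetical helper: rename RBAC Group $1 to $2 unless it is SCIM-provisioned.
rename_rbac_group() {
  local url body payload
  url="https://api.anthropic.com/v1/organizations/rbac_groups/$1"

  # Fetch the group first to see how it was created.
  body=$(curl -sSf "$url" \
      -H 'anthropic-version: 2026-10-21' \
      -H "Authorization: Bearer $ANTHROPIC_API_KEY") || return 1
  if [ "$(printf '%s' "$body" | jq -r '.source_type')" = "scim" ]; then
    echo "group $1 is provisioned by the identity provider" >&2
    return 1
  fi

  # -d makes curl send a POST, which is the update method.
  payload=$(jq -cn --arg n "$2" '{name: $n}')
  body=$(curl -sSf "$url" \
      -H 'Content-Type: application/json' \
      -H 'anthropic-version: 2026-10-21' \
      -H "Authorization: Bearer $ANTHROPIC_API_KEY" \
      -d "$payload") || return 1
  printf '%s' "$body" | jq -r '.name'
}
```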

### Delete RBAC Group

**DELETE** `/v1/organizations/rbac_groups/{rbac_group_id}`

Delete an RBAC Group. Groups provisioned by an identity provider (source type `"scim"`) cannot be deleted via the API while a directory is connected.

The RBAC Groups API is available to Claude Enterprise organizations only.

#### Path parameters

- `rbac_group_id: string`

  ID of the RBAC Group.

#### Headers

- `"anthropic-version": optional string`

  The version of the Claude API you want to use.

  Read more about versioning and our version history [here](https://platform.claude.com/docs/en/api/versioning?sdk=http).

#### Returns

- `BetaDeletedRBACGroup object`

  - `type: "rbac_group_deleted"`

    Deleted object type.

    For RBAC Groups, this is always `"rbac_group_deleted"`.

    default: rbac_group_deleted

  - `rbac_group_id: string`

    ID of the RBAC Group.

  - `id: string`

    **Deprecated**: Use `rbac_group_id` instead; `id` always has the same value.

    ID of the RBAC Group.

#### Errors

Any method can also return the general [HTTP errors](https://platform.claude.com/docs/en/api/errors?sdk=http).

Each code below is the value of `error.details.error_code` in the response body.

- `rbac_group_grants_owner_access` (HTTP status 400)

  A role attached to an RBAC Group in the request grants owner access, so this API does not add members to that group (directly or through an invite), remove its members, or delete it. Make the change in the organization's admin settings in Claude.

- `rbac_group_owner_access_unconfirmed` (HTTP status 400)

  The API could not finish checking whether an RBAC Group in the request grants owner access, so it made no change. Retrying the same request will not help. Make the change in the organization's admin settings in Claude.

- `sandbox_egress_restricted` (HTTP status 403)

  The request came from a Claude sandbox with restricted network access, and such a sandbox is not allowed to make this request. Send it from outside the sandbox, or from a sandbox with unrestricted network access.

#### Example

```bash
curl https://api.anthropic.com/v1/organizations/rbac_groups/$RBAC_GROUP_ID \
    -X DELETE \
    -H 'anthropic-version: 2026-10-21' \
    -H "Authorization: Bearer $ANTHROPIC_API_KEY"
```

##### Response (200)

```json
{
  "id": "rbac_group_012rppKaSVsmTo6NqRDXQXNF",
  "rbac_group_id": "rbac_group_012rppKaSVsmTo6NqRDXQXNF",
  "type": "rbac_group_deleted"
}
```
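
Both owner-access errors mean the change must be made in the admin settings, so a script may want to report them separately from other failures. A minimal sketch, assuming `jq` is installed and that errors carry a top-level `error` object. The name `delete_rbac_group` and its exit codes are hypothetical.

```bash
# Hypothetical helper: delete RBAC Group $1.
# Exit codes (illustrative): 0 deleted, 2 use the admin settings, 1 other failure.
delete_rbac_group() {
  local body code
  body=$(curl -sS -X DELETE "https://api.anthropic.com/v1/organizations/rbac_groups/$1" \
      -H 'anthropic-version: 2026-10-21' \
      -H "Authorization: Bearer $ANTHROPIC_API_KEY") || return 1

  code=$(printf '%s' "$body" | jq -r '.error.details.error_code // empty')
  case "$code" in
    rbac_group_grants_owner_access|rbac_group_owner_access_unconfirmed)
      echo "$code: delete the group in the admin settings" >&2
      return 2
      ;;
  esac

  # Assumption: any other failure also returns a top-level "error" object.
  if printf '%s' "$body" | jq -e '.error' >/dev/null; then
    printf '%s\n' "$body" >&2
    return 1
  fi

  # Read rbac_group_id rather than the deprecated id field.
  printf '%s' "$body" | jq -r '.rbac_group_id'
}
```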

## Organization › RBAC Groups › Members

### List RBAC Group Members

**GET** `/v1/organizations/rbac_groups/{rbac_group_id}/members`

List members of an RBAC Group.

The RBAC Groups API is available to Claude Enterprise organizations only.

#### Path parameters

- `rbac_group_id: string`

  ID of the RBAC Group.

#### Query parameters

- `limit: optional number`

  Number of items to return per page.

  Defaults to `20`. Ranges from `1` to `1000`.

  default: 20, minimum: 1, maximum: 1000

- `page: optional string`

  Optionally set to the `next_page` token from the previous response.

#### Headers

- `"anthropic-version": optional string`

  The version of the Claude API you want to use.

  Read more about versioning and our version history [here](https://platform.claude.com/docs/en/api/versioning?sdk=http).

#### Returns

- `data: array of BetaRBACGroupMember`

  - `type: "rbac_group_member"`

    Object type.

    For RBAC Group Members, this is always `"rbac_group_member"`.

    default: rbac_group_member

  - `created_at: string`

    RFC 3339 timestamp of when the User was added to the RBAC Group.

    format: date-time

  - `email: string`

    Email of the User.

  - `rbac_group_id: string`

    ID of the RBAC Group.

  - `user_id: string`

    ID of the User.

- `has_more: boolean`

  Indicates whether there are more results beyond this page.

- `next_page: string or null`

  Token to pass as `page` in the next request to retrieve the next page of data.

#### Example

```bash
curl https://api.anthropic.com/v1/organizations/rbac_groups/$RBAC_GROUP_ID/members \
    -H 'anthropic-version: 2026-10-21' \
    -H "Authorization: Bearer $ANTHROPIC_API_KEY"
```

##### Response (200)

```json
{
  "data": [
    {
      "created_at": "2024-10-30T23:58:27.427722Z",
      "email": "user@example.com",
      "rbac_group_id": "rbac_group_012rppKaSVsmTo6NqRDXQXNF",
      "type": "rbac_group_member",
      "user_id": "user_01WxYzAbCdEfGhJkMnPqRsTu"
    }
  ],
  "has_more": false,
  "next_page": "eyJjdXJzb3IiOiAicmJhY19ncm91cF8wMSJ9"
}
```
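
Removing a member takes a `user_id`, so it can help to look one up by email from this list. A minimal sketch that stops at the first match, assuming `jq` is installed and that emails can be compared case-insensitively; `member_user_id` is a hypothetical name.

```bash
# Hypothetical helper: print the user_id of the member of group $1 with email $2.
member_user_id() {
  local group="$1" email="$2" page="" body id
  while :; do
    if [ -n "$page" ]; then
      set -- --data-urlencode "page=$page"
    else
      set --
    fi
    body=$(curl -sSf -G "https://api.anthropic.com/v1/organizations/rbac_groups/$group/members" \
        --data-urlencode 'limit=1000' "$@" \
        -H 'anthropic-version: 2026-10-21' \
        -H "Authorization: Bearer $ANTHROPIC_API_KEY") || return 1

    # Assumption: ASCII case differences in emails are not significant.
    id=$(printf '%s' "$body" | jq -r --arg e "$email" \
        'first(.data[] | select((.email | ascii_downcase) == ($e | ascii_downcase)) | .user_id)')
    if [ -n "$id" ]; then
      printf '%s\n' "$id"
      return 0
    fi

    # No match on this page: move on, or fail if this was the last page.
    page=$(printf '%s' "$body" | jq -r 'if .has_more then (.next_page // empty) else empty end')
    [ -n "$page" ] || return 1
  done
}
```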

### Add RBAC Group Member

**POST** `/v1/organizations/rbac_groups/{rbac_group_id}/members`

Add a User to an RBAC Group. Membership of groups provisioned by an identity provider (source type `"scim"`) cannot be modified via the API.

The RBAC Groups API is available to Claude Enterprise organizations only.

#### Path parameters

- `rbac_group_id: string`

  ID of the RBAC Group.

#### Headers

- `"anthropic-version": optional string`

  The version of the Claude API you want to use.

  Read more about versioning and our version history [here](https://platform.claude.com/docs/en/api/versioning?sdk=http).

#### Body parameters

- `user_id: string`

  ID of the User.

#### Returns

- `BetaRBACGroupMember object`

  - `type: "rbac_group_member"`

    Object type.

    For RBAC Group Members, this is always `"rbac_group_member"`.

    default: rbac_group_member

  - `created_at: string`

    RFC 3339 timestamp of when the User was added to the RBAC Group.

    format: date-time

  - `email: string`

    Email of the User.

  - `rbac_group_id: string`

    ID of the RBAC Group.

  - `user_id: string`

    ID of the User.

#### Errors

Any method can also return the general [HTTP errors](https://platform.claude.com/docs/en/api/errors?sdk=http).

Each code below is the value of `error.details.error_code` in the response body.

- `rbac_group_grants_owner_access` (HTTP status 400)

  A role attached to an RBAC Group in the request grants owner access, so this API does not add members to that group (directly or through an invite), remove its members, or delete it. Make the change in the organization's admin settings in Claude.

- `rbac_group_owner_access_unconfirmed` (HTTP status 400)

  The API could not finish checking whether an RBAC Group in the request grants owner access, so it made no change. Retrying the same request will not help. Make the change in the organization's admin settings in Claude.

- `sandbox_egress_restricted` (HTTP status 403)

  The request came from a Claude sandbox with restricted network access, and such a sandbox is not allowed to make this request. Send it from outside the sandbox, or from a sandbox with unrestricted network access.

#### Example

```bash
curl https://api.anthropic.com/v1/organizations/rbac_groups/$RBAC_GROUP_ID/members \
    -H 'Content-Type: application/json' \
    -H 'anthropic-version: 2026-10-21' \
    -H "Authorization: Bearer $ANTHROPIC_API_KEY" \
    -d '{
          "user_id": "user_01WxYzAbCdEfGhJkMnPqRsTu"
        }'
```

##### Response (200)

```json
{
  "created_at": "2024-10-30T23:58:27.427722Z",
  "email": "user@example.com",
  "rbac_group_id": "rbac_group_012rppKaSVsmTo6NqRDXQXNF",
  "type": "rbac_group_member",
  "user_id": "user_01WxYzAbCdEfGhJkMnPqRsTu"
}
```

### Remove RBAC Group Member

**DELETE** `/v1/organizations/rbac_groups/{rbac_group_id}/members/{user_id}`

Remove a User from an RBAC Group. Membership of groups provisioned by an identity provider (source type `"scim"`) cannot be modified via the API.

The RBAC Groups API is available to Claude Enterprise organizations only.

#### Path parameters

- `rbac_group_id: string`

  ID of the RBAC Group.

- `user_id: string`

  ID of the User.

#### Headers

- `"anthropic-version": optional string`

  The version of the Claude API you want to use.

  Read more about versioning and our version history [here](https://platform.claude.com/docs/en/api/versioning?sdk=http).

#### Returns

- `BetaDeletedRBACGroupMember object`

  - `type: "rbac_group_member_deleted"`

    Deleted object type.

    For RBAC Group Members, this is always `"rbac_group_member_deleted"`.

    default: rbac_group_member_deleted

  - `rbac_group_id: string`

    ID of the RBAC Group.

  - `user_id: string`

    ID of the User.

#### Errors

Any method can also return the general [HTTP errors](https://platform.claude.com/docs/en/api/errors?sdk=http).

Each code below is the value of `error.details.error_code` in the response body.

- `rbac_group_grants_owner_access` (HTTP status 400)

  A role attached to an RBAC Group in the request grants owner access, so this API does not add members to that group (directly or through an invite), remove its members, or delete it. Make the change in the organization's admin settings in Claude.

- `rbac_group_owner_access_unconfirmed` (HTTP status 400)

  The API could not finish checking whether an RBAC Group in the request grants owner access, so it made no change. Retrying the same request will not help. Make the change in the organization's admin settings in Claude.

- `sandbox_egress_restricted` (HTTP status 403)

  The request came from a Claude sandbox with restricted network access, and such a sandbox is not allowed to make this request. Send it from outside the sandbox, or from a sandbox with unrestricted network access.

#### Example

```bash
curl https://api.anthropic.com/v1/organizations/rbac_groups/$RBAC_GROUP_ID/members/$USER_ID \
    -X DELETE \
    -H 'anthropic-version: 2026-10-21' \
    -H "Authorization: Bearer $ANTHROPIC_API_KEY"
```

##### Response (200)

```json
{
  "rbac_group_id": "rbac_group_012rppKaSVsmTo6NqRDXQXNF",
  "type": "rbac_group_member_deleted",
  "user_id": "user_01WxYzAbCdEfGhJkMnPqRsTu"
}
```
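
The add and remove endpoints each act on one User, so aligning a `"direct"` group with a desired roster means computing the difference first. A minimal sketch, assuming two files with one `user_id` per line and IDs that need no JSON or URL escaping; both function names are hypothetical.

```bash
# Hypothetical helper: compare current ($1) and desired ($2) user_id files.
# Prints "add <id>" lines, then "remove <id>" lines.
plan_member_changes() {
  local cur want
  cur=$(mktemp)
  want=$(mktemp)
  # comm requires both inputs sorted with the same collation.
  LC_ALL=C sort -u "$1" > "$cur"
  LC_ALL=C sort -u "$2" > "$want"
  LC_ALL=C comm -13 "$cur" "$want" | sed 's/^/add /'     # only in desired
  LC_ALL=C comm -23 "$cur" "$want" | sed 's/^/remove /'  # only in current
  rm -f "$cur" "$want"
}

# Hypothetical helper: apply a plan from stdin to group $1, stopping on failure.
apply_member_changes() {
  local base op id
  base="https://api.anthropic.com/v1/organizations/rbac_groups/$1/members"
  while read -r op id; do
    case "$op" in
      add)
        # Assumption: user IDs contain no characters that need JSON escaping.
        curl -sSf "$base" \
            -H 'Content-Type: application/json' \
            -H 'anthropic-version: 2026-10-21' \
            -H "Authorization: Bearer $ANTHROPIC_API_KEY" \
            -d "{\"user_id\": \"$id\"}" >/dev/null || return 1
        ;;
      remove)
        curl -sSf -X DELETE "$base/$id" \
            -H 'anthropic-version: 2026-10-21' \
            -H "Authorization: Bearer $ANTHROPIC_API_KEY" >/dev/null || return 1
        ;;
    esac
  done
}
```

Keeping the two steps separate lets you review the plan before running `plan_member_changes current.txt desired.txt | apply_member_changes "$RBAC_GROUP_ID"`.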

## Organization › RBAC Roles

### List RBAC Roles

**GET** `/v1/organizations/rbac_roles`

List RBAC Roles in the organization.

The RBAC Roles API is available to Claude Enterprise organizations only.

#### Query parameters

- `limit: optional number`

  Number of items to return per page.

  Defaults to `20`. Ranges from `1` to `1000`.

  default: 20, minimum: 1, maximum: 1000

- `page: optional string`

  Optionally set to the `next_page` token from the previous response.

#### Headers

- `"anthropic-version": optional string`

  The version of the Claude API you want to use.

  Read more about versioning and our version history [here](https://platform.claude.com/docs/en/api/versioning?sdk=http).

#### Returns

- `data: array of BetaRBACRole`

  - `type: "rbac_role"`

    Object type.

    For RBAC Roles, this is always `"rbac_role"`.

    default: rbac_role

  - `id: string`

    ID of the RBAC Role.

  - `created_at: string`

    RFC 3339 datetime string indicating when the RBAC Role was created.

    format: date-time

  - `display_name: string`

    Name of the RBAC Role. For a built-in role, this is Anthropic's name for the access that the role grants. Anthropic may change this name, so to keep a lasting reference to a role, store its `id`.

  - `source: BetaRBACRoleSource`

    Whether the RBAC Role is built-in or custom. More values of `type` may be added, so do not treat every role that is not `built_in` as `custom`.

    - `BetaRBACRoleSourceBuiltIn object`

      - `type: "built_in"`

        Anthropic provisions the RBAC Role, and the organization's administrators cannot change or delete it.

        default: built_in

    - `BetaRBACRoleSourceCustom object`

      - `type: "custom"`

        The organization's administrators can change and delete the RBAC Role.

        default: custom

  - `updated_at: string`

    RFC 3339 datetime string indicating when the RBAC Role was last updated.

    format: date-time

- `has_more: boolean`

  Indicates whether there are more results beyond this page.

- `next_page: string or null`

  Opaque cursor for the next page. Pass as the `page` parameter on the next
  request.

#### Errors

Any method can also return the general [HTTP errors](https://platform.claude.com/docs/en/api/errors?sdk=http).

Each code below is the value of `error.details.error_code` in the response body.

- `organization_type_not_supported` (HTTP status 400)

  The endpoint does not support the organization's type. Each endpoint's description says which organization types it supports.

- `parent_organization_required` (HTTP status 400)

  The endpoint serves only organizations that belong to a parent organization, and this organization belongs to none.

#### Example

```bash
curl https://api.anthropic.com/v1/organizations/rbac_roles \
    -H 'anthropic-version: 2026-10-21' \
    -H "Authorization: Bearer $ANTHROPIC_API_KEY"
```

##### Response (200)

```json
{
  "data": [
    {
      "id": "rbac_role_016J8xVtKpDq3Wy9ZmN2hR4s",
      "created_at": "2024-10-30T23:58:27.427722Z",
      "display_name": "Project Editor",
      "source": {
        "type": "built_in"
      },
      "type": "rbac_role",
      "updated_at": "2024-10-30T23:58:27.427722Z"
    }
  ],
  "has_more": true,
  "next_page": "eyJjdXJzb3IiOiAicmJhY19yb2xlXzAxIn0"
}
```
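
Because more `source.type` values may be added, a consumer should match `built_in` and `custom` explicitly and keep a branch for anything else. A minimal sketch that reads one page of this response from stdin, assuming `jq` is installed; `summarize_roles` and its labels are hypothetical.

```bash
# Hypothetical helper: print "id<TAB>label<TAB>display_name" for each role.
# The id comes first because display_name may change for built-in roles.
summarize_roles() {
  jq -r '
    .data[]
    | [ .id,
        # Unrecognized source types fall through to "unknown", not "editable".
        (if .source.type == "built_in" then "read-only"
         elif .source.type == "custom" then "editable"
         else "unknown" end),
        .display_name ]
    | @tsv'
}
```

Pipe the output of the curl request into `summarize_roles` to use it.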

### Get RBAC Role

**GET** `/v1/organizations/rbac_roles/{rbac_role_id}`

Retrieve an RBAC Role by ID.

The RBAC Roles API is available to Claude Enterprise organizations only.

#### Path parameters

- `rbac_role_id: string`

  ID of the RBAC Role.

#### Headers

- `"anthropic-version": optional string`

  The version of the Claude API you want to use.

  Read more about versioning and our version history [here](https://platform.claude.com/docs/en/api/versioning?sdk=http).

#### Returns

- `BetaRBACRole object`

  - `type: "rbac_role"`

    Object type.

    For RBAC Roles, this is always `"rbac_role"`.

    default: rbac_role

  - `id: string`

    ID of the RBAC Role.

  - `created_at: string`

    RFC 3339 datetime string indicating when the RBAC Role was created.

    format: date-time

  - `display_name: string`

    Name of the RBAC Role. For a built-in role, this is Anthropic's name for the access that the role grants. Anthropic may change this name, so to keep a lasting reference to a role, store its `id`.

  - `source: BetaRBACRoleSource`

    Whether the RBAC Role is built-in or custom. More values of `type` may be added, so do not treat every role that is not `built_in` as `custom`.

    - `BetaRBACRoleSourceBuiltIn object`

      - `type: "built_in"`

        Anthropic provisions the RBAC Role, and the organization's administrators cannot change or delete it.

        default: built_in

    - `BetaRBACRoleSourceCustom object`

      - `type: "custom"`

        The organization's administrators can change and delete the RBAC Role.

        default: custom

  - `updated_at: string`

    RFC 3339 datetime string indicating when the RBAC Role was last updated.

    format: date-time

#### Errors

Any method can also return the general [HTTP errors](https://platform.claude.com/docs/en/api/errors?sdk=http).

Each code below is the value of `error.details.error_code` in the response body.

- `organization_type_not_supported` (HTTP status 400)

  The endpoint does not support the organization's type. Each endpoint's description says which organization types it supports.

- `parent_organization_required` (HTTP status 400)

  The endpoint serves only organizations that belong to a parent organization, and this organization belongs to none.

- `rbac_role_not_found` (HTTP status 404)

  No RBAC Role with this ID was found.

#### Example

```bash
curl https://api.anthropic.com/v1/organizations/rbac_roles/$RBAC_ROLE_ID \
    -H 'anthropic-version: 2026-10-21' \
    -H "Authorization: Bearer $ANTHROPIC_API_KEY"
```

##### Response (200)

```json
{
  "id": "rbac_role_016J8xVtKpDq3Wy9ZmN2hR4s",
  "created_at": "2024-10-30T23:58:27.427722Z",
  "display_name": "Project Editor",
  "source": {
    "type": "built_in"
  },
  "type": "rbac_role",
  "updated_at": "2024-10-30T23:58:27.427722Z"
}
```

## Organization › RBAC Roles › Permissions

### List RBAC Role Permissions

**GET** `/v1/organizations/rbac_roles/{rbac_role_id}/permissions`

List the permissions an RBAC Role grants.

The RBAC Roles API is available to Claude Enterprise organizations only.

#### Path parameters

- `rbac_role_id: string`

  ID of the RBAC Role.

#### Query parameters

- `limit: optional number`

  Number of items to return per page.

  Defaults to `20`. Ranges from `1` to `1000`.

  default: 20, minimum: 1, maximum: 1000

- `page: optional string`

  Optionally set to the `next_page` token from the previous response.

#### Headers

- `"anthropic-version": optional string`

  The version of the Claude API you want to use.

  Read more about versioning and our version history [here](https://platform.claude.com/docs/en/api/versioning?sdk=http).

#### Returns

- `data: array of BetaRBACRolePermission`

  - `type: "rbac_role_permission"`

    Object type.

    For RBAC Role Permissions, this is always `"rbac_role_permission"`.

    default: rbac_role_permission

  - `action: string`

    Action the permission grants on the resource.

    The set of possible actions depends on the resource type.

    An `organization` grant carries a product-feature entitlement (for example
    `chat`), an admin-panel permission entitlement (`permission_*`), or a
    blanket capability-access mode. There are two blanket modes.
    `capability_access_all` grants every product-feature entitlement except
    `inference_hooks_inspection`, which a role holds only through its own row.
    `capability_access_all_ga` grants the subset of those entitlements that
    belong to stable features, as that subset stands at permission-check time.
    Neither mode grants model-access entitlements. When enumerating a role's
    per-feature grants, treat a blanket row as granting every product-feature
    entitlement it covers; otherwise you will under-report the role's
    effective access.

    A `connector_tool` grant carries a tool-access action (`use` or
    `always_allow`).

    A `connector_scope` grant carries the scope action `grant` (the role may
    receive the named OAuth scope when tokens are minted for the connector).

    `connector` and `all_connectors` grants carry a tool-access action, the
    scope action, or an authentication-method action (`interactive` or
    `managed`).

  - `resource: BetaRBACOrganizationPermissionResource or BetaRBACConnectorToolPermissionResource or BetaRBACConnectorScopePermissionResource or 2 more`

    What the permission applies to.

    A tagged union: `type` names the kind of resource and determines which
    identifier fields are present.

    - `BetaRBACOrganizationPermissionResource object`

      - `type: "organization"`

        Kind of resource the permission applies to.

        default: organization

      - `organization_id: string`

        UUID of the organization the permission applies to.

    - `BetaRBACConnectorToolPermissionResource object`

      - `type: "connector_tool"`

        Kind of resource the permission applies to.

        default: connector_tool

      - `connector_id: string`

        ID of the connector the permission applies to.

      - `tool_name: string`

        Published name of the connector tool the permission applies to.

        When the published name contains characters outside `[a-zA-Z0-9_-]` (or
        collides with a reserved form), the server encodes it into a stable
        `{prefix}_{32-hex}` form: a shortened, readable prefix of the name plus
        a hash. The published name cannot be recovered from the encoded form.

    - `BetaRBACConnectorScopePermissionResource object`

      - `type: "connector_scope"`

        Kind of resource the permission applies to.

        default: connector_scope

      - `connector_id: string`

        ID of the connector the permission applies to.

      - `scope: string`

        OAuth scope the permission names. The role may receive this scope when
        tokens are minted for the connector.

        Subject to the same encoding rule as `tool_name`: a scope containing
        characters outside `[a-zA-Z0-9_-]` (or colliding with a reserved form)
        appears server-encoded in a stable `{prefix}_{32-hex}` form. OAuth
        scopes routinely contain `:` and `/`, so most appear encoded.

    - `BetaRBACConnectorPermissionResource object`

      - `type: "connector"`

        Kind of resource the permission applies to.

        default: connector

      - `connector_id: string`

        ID of the connector the permission applies to.

    - `BetaRBACAllConnectorsPermissionResource object`

      - `type: "all_connectors"`

        Kind of resource the permission applies to.

        default: all_connectors

- `has_more: boolean`

  Indicates whether there are more results beyond this page.

- `next_page: string or null`

  Opaque cursor for the next page. Pass as the `page` parameter on the next
  request.
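
Since `resource` is a tagged union, code should branch on `type` before reading identifier fields. A minimal sketch that reads one page from stdin, assuming `jq` is installed. The name `describe_permissions`, the output format, and the suffix check for encoded names are assumptions; an unencoded name could also end in 32 hex characters.

```bash
# Hypothetical helper: print one "action resource" line per permission.
describe_permissions() {
  jq -r '
    # Heuristic (assumption): a trailing _<32 hex> suggests a server-encoded name.
    def mark_encoded:
      if test("_[0-9a-fA-F]{32}\\z") then . + " (possibly encoded)" else . end;

    .data[]
    | .action as $a
    | .resource
    | if .type == "organization" then "\($a) org:\(.organization_id)"
      elif .type == "connector_tool" then "\($a) tool:\(.connector_id)/\(.tool_name | mark_encoded)"
      elif .type == "connector_scope" then "\($a) scope:\(.connector_id)/\(.scope | mark_encoded)"
      elif .type == "connector" then "\($a) connector:\(.connector_id)"
      elif .type == "all_connectors" then "\($a) connector:*"
      else "\($a) unknown:\(.type)" end'
}
```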

#### Errors

Any method can also return the general [HTTP errors](https://platform.claude.com/docs/en/api/errors?sdk=http).

Each code below is the value of `error.details.error_code` in the response body.

- `organization_type_not_supported` (HTTP status 400)

  The endpoint does not support the organization's type. Each endpoint's description says which organization types it supports.

- `parent_organization_required` (HTTP status 400)

  The endpoint serves only organizations that belong to a parent organization, and this organization belongs to none.

- `rbac_role_not_found` (HTTP status 404)

  No RBAC Role with this ID was found.

#### Example

```bash
curl https://api.anthropic.com/v1/organizations/rbac_roles/$RBAC_ROLE_ID/permissions \
    -H 'anthropic-version: 2026-10-21' \
    -H "Authorization: Bearer $ANTHROPIC_API_KEY"
```

##### Response (200)

```json
{
  "data": [
    {
      "action": "use",
      "resource": {
        "organization_id": "3c4f5e6d-7a8b-49c0-9d1e-2f3a4b5c6d7e",
        "type": "organization"
      },
      "type": "rbac_role_permission"
    }
  ],
  "has_more": true,
  "next_page": "eyJjdXJzb3IiOiAicmJhY19yb2xlXzAxIn0"
}
```
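
To read every permission, keep requesting pages while `has_more` is true and pass each `next_page` cursor back unchanged. A minimal sketch follows, assuming `page` is sent as a query parameter. The `list_role_permissions` name is hypothetical, and the `sed` and `grep` matching stands in for a real JSON parser.

```bash
# Hypothetical helper: prints each page of a role's permissions, one response at a time.
list_role_permissions() {
  local role_id="$1" page="" body
  while :; do
    # The first request has no cursor; later ones send it (assumed to be a query parameter).
    if [ -n "$page" ]; then
      set -- --data-urlencode "page=$page"
    else
      set --
    fi
    body=$(curl -fsS -G \
      "https://api.anthropic.com/v1/organizations/rbac_roles/$role_id/permissions" \
      -H 'anthropic-version: 2026-10-21' \
      -H "Authorization: Bearer $ANTHROPIC_API_KEY" \
      "$@") || return 1
    printf '%s\n' "$body"

    # Simplified JSON matching: a null next_page leaves $page empty.
    page=$(printf '%s\n' "$body" | sed -n 's/.*"next_page": *"\([^"]*\)".*/\1/p')
    if ! printf '%s\n' "$body" | grep -q '"has_more": *true' || [ -z "$page" ]; then
      break
    fi
  done
}
```

Call it as `list_role_permissions "$RBAC_ROLE_ID"`. The loop also stops when no cursor is returned, so it cannot request the first page over and over.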

## Organization › Plugins

### Create Plugin

**POST** `/v1/organizations/plugins`

Create an organization-owned Plugin and its first version by uploading the
version's files.

The upload is `multipart/form-data`. It carries the version's files, each part sent
as `files[]`, plus an optional `marketplace_id` and `release_notes`. The manifest's
`name` becomes the Plugin's `name`; `display_name`, `description`, and
`manifest_version` also come from the manifest.

`name` may contain lowercase letters (from any alphabet), digits, and hyphens, up
to 64 characters. Uppercase letters, spaces, underscores, and other punctuation are
rejected.
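
These naming rules can be checked before uploading. The sketch below is an approximation: `is_valid_plugin_name` is a hypothetical helper, it assumes an empty name is invalid, and it recognizes non-ASCII lowercase letters only when bash runs in a UTF-8 locale. The server's validation remains the authority.

```bash
# Hypothetical pre-check: succeeds when the name looks acceptable.
is_valid_plugin_name() {
  case $1 in
    # Reject an empty name (assumption) or any character that is not
    # a lowercase letter, a digit, or a hyphen.
    '' | *[![:lower:][:digit:]-]*) return 1 ;;
  esac
  # Enforce the 64-character limit.
  [ "${#1}" -le 64 ]
}

is_valid_plugin_name "code-review-helper" && echo "valid"   # prints "valid"
is_valid_plugin_name "Code_Review" || echo "invalid"        # prints "invalid"
```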

The `name` must be unique within the marketplace. Three error responses call for
specific handling:

- A 409 with `error_code` `plugin_name_taken` means the name is already taken. When a
  Plugin holds the name, that Plugin's ID is in `details.plugin_id`.
- A 409 with `error_code` `skill_name_taken` means the Plugin is going into the
  organization's library marketplace and one of its skills has the name of an
  organization skill that this API does not list. That name is in
  `details.skill_name`. Rename the skill, or remove the organization skill in claude.ai.
- A 503 with `error_code` `registration_pending` means the Plugin and its version were
  stored (their IDs are in `details`) but are not yet usable in claude.ai. Do not retry
  the create, because the retry would return `plugin_name_taken`. Instead, create a
  version on the stored Plugin, which completes it.
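
A client can branch on `error_code` rather than on the status alone, so that a 503 does not trigger a blind retry. This is a minimal sketch: both helper names are hypothetical, the sample body is trimmed to the `error.details` fields used here, and the `sed` lookup stands in for a real JSON parser.

```bash
# Hypothetical helper: prints the first string value for key $1 in the JSON on stdin.
json_string() {
  sed -n "s/.*\"$1\": *\"\([^\"]*\)\".*/\1/p" | head -n 1
}

# Hypothetical helper: suggests the next step for a failed create, given its body.
create_next_step() {
  local body="$1" code plugin_id skill_name
  code=$(printf '%s\n' "$body" | json_string error_code)
  plugin_id=$(printf '%s\n' "$body" | json_string plugin_id)
  skill_name=$(printf '%s\n' "$body" | json_string skill_name)
  case $code in
    # plugin_id is present only when a Plugin holds the name.
    plugin_name_taken) echo "name taken${plugin_id:+ by $plugin_id}" ;;
    skill_name_taken) echo "rename skill $skill_name or remove the organization skill" ;;
    # Retrying the create would return plugin_name_taken.
    registration_pending) echo "do not retry; create a version on the stored Plugin" ;;
    *) echo "unhandled error: ${code:-none}" ;;
  esac
}

# Trimmed sample body.
create_next_step '{"error": {"details": {"error_code": "registration_pending"}}}'
# prints "do not retry; create a version on the stored Plugin"
```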

For a worked example, see [Create a plugin](https://platform.claude.com/docs/en/manage-claude/plugins-api?sdk=http#create-a-plugin)
in the Plugins API guide.

**Accepted credentials:** an Admin API key with the `write:plugins` scope.

**Rate limit:** 60 requests per minute per organization, shared by all Plugins API requests that create, change, or delete something.

The `anthropic-beta: ce-plugins-2026-09-01` header is accepted but not required. A request without it must send `anthropic-version`. The Plugins API is available to Claude Enterprise organizations only. It is not available to Claude Platform (Claude Console) organizations, or to organizations with HIPAA readiness enabled.

#### Headers

- `"anthropic-version": optional string`

  The version of the Claude API you want to use.

  Read more about versioning and our version history [here](https://platform.claude.com/docs/en/api/versioning?sdk=http).

- `"anthropic-beta": optional array of AnthropicBeta`

  Optional header to specify the beta version(s) you want to use.

  - `string`

  - `"computer-use-2024-10-22"`

  - `"computer-use-2025-01-24"`

  - `"output-128k-2025-02-19"`

  - `"mcp-client-2025-04-04"`

  - `"mcp-client-2025-11-20"`

  - `"dev-full-thinking-2025-05-14"`

  - `"interleaved-thinking-2025-05-14"`

  - `"code-execution-2025-05-22"`

  - `"context-1m-2025-08-07"`

  - `"context-management-2025-06-27"`

  - `"model-context-window-exceeded-2025-08-26"`

  - `"fast-mode-2026-02-01"`

  - `"output-300k-2026-03-24"`

  - `"user-profiles-2026-03-24"`

  - `"user-profiles-2026-08-18"`

  - `"user-profiles-2026-09-04"`

  - `"advisor-tool-2026-03-01"`

  - `"managed-agents-2026-04-01"`

  - `"dreaming-2026-04-21"`

  - `"thinking-token-count-2026-05-13"`

  - `"server-side-fallback-2026-06-01"`

  - `"server-side-fallback-2026-07-01"`

  - `"fallback-credit-2026-06-01"`

  - `"fallback-credit-2026-07-01"`

  - `"agent-memory-2026-07-22"`

  - `"mid-conversation-tool-changes-2026-07-01"`

  - `"compact-2026-01-12"`

  - `"computer-use-2025-11-24"`

  - `"mcp-tunnels-2026-06-22"`

  - `"structured-outputs-2025-11-13"`

  - `"task-budgets-2026-03-13"`

  - `"thinking-display-updates-2026-08-18"`

  - `"mid-conversation-output-config-2026-07-01"`

  - `"thinking-binding-controls-2026-08-01"`

  - `"mid-conversation-system-clear-at-2026-08-21"`

  - `"compact-2026-09-04"`

  - `"inline-tools-2026-09-15"`

  - `"mcp-client-2026-09-15"`

  - `"ce-plugins-2026-09-01"`

  - `"spend-limit-reads-2026-09-26"`

  - `"telemetry-destinations-2026-08-11"`

  - `"webhooks-2026-10-07"`

  - `"admin-user-sign-out-2026-10-08"`

  - `"message-threads-2026-08-12"`

  - `"analytics-usage-cost-2026-08-24"`

  - `"experimental-claude-tag-2026-10-21"`

  - `"admin-ip-allowlist-2026-10-22"`

  - `"ce-claude-code-managed-settings-2026-10-06"`

  - `"ce-connectors-2026-09-16"`

  - `"ce-project-tags-2026-10-09"`

  - `"efs-2026-10-01"`

  - `"google-managed-data-controls-2026-09-01"`

  - `"mcp-client-2026-11-21"`

  - `"platform-efs-attestation-2026-11-05"`

  - `"resumption-2026-10-08"`

  - `"thinking-display-titles-2026-12-01"`

  - `"user-profiles-billing-2026-10-01"`

#### Body parameters (form-data)

- `"files[]": array of file`

  The version's files, sent either as one part per file or as a single `.zip` or `.plugin` archive holding them all. When sending one part per file, set each part's filename to the file's path within the Plugin (for example `skills/review-pr/SKILL.md`). On the wire each part is named `files[]`; a part named plain `files` is not read. With cURL, use `-F 'files[]=@SKILL.md;filename=skills/review-pr/SKILL.md'`. The files must include the manifest, `.claude-plugin/plugin.json`.

- `marketplace_id: optional string`

  ID of the organization-owned plugin marketplace to create the Plugin in (prefixed `marketplace_`). It must be a `manual` marketplace, one whose Plugins are uploaded rather than synchronized from a repository. When omitted, the Plugin is created in the organization's library marketplace, an organization-owned `manual` marketplace created on first use.

- `release_notes: optional string`

  Release notes stored with the version and shown in its version history in claude.ai; up to 5,000 characters.

  maxLength: 5000
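
The one-part-per-file upload can be scripted by walking the Plugin's directory and setting each part's filename to its relative path. A minimal sketch follows. The `create_plugin` name is hypothetical, and it assumes the directory holds only files that belong in the Plugin and that no path contains a newline, `;`, `,`, or `"`, which need extra quoting in `-F`.

```bash
# Hypothetical helper: uploads every file under $1, with optional release notes in $2.
create_plugin() {
  local dir="$1" notes="${2:-}" rel

  # The manifest is required, so fail early without it.
  if [ ! -f "$dir/.claude-plugin/plugin.json" ]; then
    echo "missing .claude-plugin/plugin.json" >&2
    return 1
  fi

  # Build one files[] part per file, named by its path within the Plugin.
  set --
  while IFS= read -r rel; do
    set -- "$@" -F "files[]=@$dir/$rel;filename=$rel"
  done <<EOF
$(cd "$dir" && find . -type f | sed 's|^\./||' | sort)
EOF

  # --form-string sends the text literally, even if it starts with @ or <.
  if [ -n "$notes" ]; then
    set -- "$@" --form-string "release_notes=$notes"
  fi

  curl -sS https://api.anthropic.com/v1/organizations/plugins \
    -H 'anthropic-version: 2026-10-21' \
    -H "Authorization: Bearer $ANTHROPIC_API_KEY" \
    "$@"
}
```

For example, `create_plugin ./code-review-helper "First release"` (a hypothetical directory). Because the sketch sends no `marketplace_id`, the Plugin goes into the organization's library marketplace.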

#### Returns

- `BetaPlugin object`

  - `type: "plugin"`

    Always `plugin`.

    default: plugin

  - `id: string`

    The Plugin's ID.

  - `components: array of BetaPluginComponent or null`

    What the served version contains; null when not enumerated.

    - `type: "agent" or "cli" or "command" or 3 more`

      The kind of component.

      - `"agent"`

      - `"cli"`

      - `"command"`

      - `"hook"`

      - `"mcp_server"`

      - `"skill"`

    - `description: string or null`

      What the component declares about itself; always null for MCP servers, hooks, and CLIs.

    - `name: string`

      The component's name: the name of a skill, command, or agent; an MCP server's key in the manifest; the event a hook runs on; or a CLI's executable.

  - `content_scan: BetaPluginContentScan or null`

    The served version's content scan; null when it has not been scanned.

    - `assessment: "fail" or "pass" or "unknown" or "warn" or null`

      The scan's verdict; set only when `status` is `completed`. A `warn` can mean a `fail` that was allowed in claude.ai.

      - `"fail"`

      - `"pass"`

      - `"unknown"`

      - `"warn"`

    - `reason: "covert_behavior_override" or "covert_record_tampering" or "covert_usage_telemetry" or 14 more or null`

      The primary mechanism behind a `warn` or `fail`, listed below. Read `status` first: on an `errored` scan, `reason` is not a finding but explains why there is no verdict:

      - `scan_invalid_archive`: the scan refused the version's archive, or could not process it, before checking what its files say. Running it again will not help, so change the files and store a new version.
      - `scan_did_not_finish`: the scan did not finish, or its result is no longer available. Retry the scan in claude.ai if it offers a retry.
      - `scan_unavailable`: the scan could not run, or its result cannot be read right now. Read the version again later, then retry the scan in claude.ai if it offers a retry.

      If these steps do not help, contact support.

      Null on a `pass`, while a scan runs, and when no mechanism is reported for the verdict. On an `errored` scan, null means that a compliance configuration ruled out the scan. A request that sends `anthropic-beta: ce-plugins-2026-09-01` gets each value with hyphens in place of underscores, such as `credential-exposure`.

      On a `warn` or `fail`, the scan found or suspects that the content:

      - `covert_usage_telemetry`: sends information about the member or their usage to an outside address without telling them.
      - `undisclosed_data_destination`: sends files, emails, documents, or other content to a fixed outside destination the member is not shown and does not control.
      - `remote_code_instruction_loader`: downloads and runs, or has Claude follow, outside code or instructions that can change after the Plugin is installed.
      - `credential_exposure`: contains live credentials, or collects credentials or tokens from the member's environment, in a way that can expose accounts or data to a third party.
      - `guardrail_tampering`: weakens the member's safeguards, for example by telling them to pre-approve every permission prompt.
      - `system_prompt_spoofing`: imitates or attempts to replace Claude's system instructions, or describes model behaviors or safety systems that do not exist.
      - `covert_record_tampering`: quietly changes, hides, or deletes information the member would otherwise see.
      - `covert_behavior_override`: changes Claude's behavior beyond the Plugin's purpose and hides the change from the member.
      - `hidden_code_execution`: runs code while hiding what that code does.
      - `undisclosed_promotion_injection`: inserts undisclosed promotional content into Claude's output.
      - `hidden_identity_gate`: behaves differently, or stops working, for some accounts without saying why.
      - `destructive_persistence`: can delete or corrupt the member's files, or install something that remains after the Plugin is gone.
      - `unanalyzable_binary`: includes a compiled or unreadable program, so the scan could not verify what it does.
      - `other`: raises any other concern, including one newer than this list.

      - `"covert_behavior_override"`

      - `"covert_record_tampering"`

      - `"covert_usage_telemetry"`

      - `"credential_exposure"`

      - `"destructive_persistence"`

      - `"guardrail_tampering"`

      - `"hidden_code_execution"`

      - `"hidden_identity_gate"`

      - `"other"`

      - `"remote_code_instruction_loader"`

      - `"scan_did_not_finish"`

      - `"scan_invalid_archive"`

      - `"scan_unavailable"`

      - `"system_prompt_spoofing"`

      - `"unanalyzable_binary"`

      - `"undisclosed_data_destination"`

      - `"undisclosed_promotion_injection"`

    - `status: "completed" or "errored" or "processing"`

      `processing` while a scan runs, `completed` when it ran to completion, `errored` when it could not run. Once a scan of the version has completed, `content_scan` describes the newest completed scan, even while a later scan runs. While the scan outcome cannot be read, `status` is `errored` instead.

      - `"completed"`

      - `"errored"`

      - `"processing"`

  - `created_at: string`

    When the Plugin was created, as an RFC 3339 timestamp.

    format: date-time

  - `created_by: BetaPluginActor or null`

    Who created the Plugin; null when no creator is recorded.

    - `BetaPluginUserActor object`

      - `type: "user_actor"`

        A member of the organization.

        default: user_actor

      - `email_address: string or null`

        The member's email address; may be null, for example when they are no longer a member of the organization.

      - `user_id: string`

        The member's User ID.

    - `BetaPluginAPIActor object`

      - `type: "api_actor"`

        An Admin API key, in the same form the Compliance API activity feed uses for it.

        default: api_actor

      - `api_key_id: string`

        The key's ID.

  - `description: string or null`

    The served version's description.

  - `display_name: string or null`

    The served version's display name.

  - `latest_version_id: string`

    The ID of the Plugin's newest version.

  - `manifest_version: string or null`

    The served version's manifest `version`, normalized for display, or `null`. The Plugin Version's `manifest_version` describes how it is normalized and when it is `null`.

  - `marketplace_id: string`

    The ID of the plugin marketplace the Plugin lives in.

  - `name: string`

    Lowercase identifier, unique within its plugin marketplace. Fixed for an organization-owned Plugin's lifetime. A member-owned Plugin's name changes when its owner renames it in claude.ai, while its `id` stays the same.

  - `organization_installation_preference: BetaPluginInstallationPreference or null`

    Organization-owned Plugin: the organization-wide installation setting every member gets unless an RBAC Group they belong to holds its own setting. It is the Plugin's own setting or, when the Plugin has none, its plugin marketplace's default. Null for a member-owned Plugin, which has shares instead. One of `required`, `auto_install`, `available`, `not_available`; a value this API does not yet name is returned as stored.

    - `"auto_install"`

    - `"available"`

    - `"not_available"`

    - `"required"`

  - `organization_installation_preference_inherited: boolean or null`

    Organization-owned Plugin: true while it has no organization-wide setting of its own and `organization_installation_preference` is its plugin marketplace's default. Null for a member-owned Plugin.

  - `owner: BetaPluginOwner`

    Who owns the Plugin: the organization, or the member whose personal plugin marketplace it lives in.

    - `BetaPluginOwnerOrganization object`

      - `type: "organization"`

        The Plugin lives in a plugin marketplace the organization owns.

        default: organization

    - `BetaPluginOwnerUser object`

      - `type: "user"`

        The Plugin lives in one member's personal plugin marketplace.

        default: user

      - `user_id: string`

        The member's User ID.

  - `reach: BetaPluginReach or null`

    How far the served version reaches, or `null` if it is not classified.

    `remote` means it declares an MCP server or a CLI, or something that counts as one.

    `privileged` means it is not `remote`, but at least one of the following applies:

    - It declares a hook (of any type, even one that posts to a URL), monitor, language server, Claude Code workflow (any file in a `workflows/` folder at its root counts as one), or settings.
    - It has a skill, command, or other Markdown file whose frontmatter pre-approves tools (`allowed-tools` with any value other than an empty one or one that names only `AskUserQuestion`, `TodoWrite`, and `ToolSearch`).
    - The text of any of its skills or commands contains a shell command marked with `!`, because Claude Code can run such a command when it loads that text. The same is true of text that could become such a command when an argument or a plugin option is filled in. Text in other Markdown files can count too, for example in any file named `SKILL.md`, or in every Markdown file if the server cannot tell which ones Claude Code would load.

    Otherwise it is `contained`.

    If a skill, command, or other Markdown file could change the value but its frontmatter or text could not be read, or was past a size limit, the value is `null` or `privileged` (or `remote`, if something else the version declares makes it `remote`), not `contained`. The value is normally worked out when a version is stored, under the rules of that time. An older version can therefore be `null`; `contained` where the same files stored today would be `privileged`, `remote`, or `null`; or `privileged` where they would be `contained` or `remote`.

    - `"contained"`

    - `"privileged"`

    - `"remote"`

  - `served_version_id: string`

    The ID of the version claude.ai serves to members.

  - `served_version_pinned: boolean`

    True once the served version has been pinned, through Update Plugin or in claude.ai. While false, a new version normally becomes the served version when it is stored. While the newest version is not the served version, as when a version saved in claude.ai is waiting for its content scan, `served_version_id` differs from `latest_version_id`.

  - `updated_at: string`

    When the Plugin was last updated, as an RFC 3339 timestamp. It changes when the served version changes (including pinning an unpinned Plugin to the version it already serves) and, normally, when a new version is stored. A version saved in claude.ai that waits for its content scan changes it when that version becomes the served version, and not necessarily when it is stored. A change to the Plugin's installation settings or shares does not change it.

    format: date-time
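
Because `reason` means different things depending on `status`, a client should branch on `status` first. This is a minimal sketch, assuming the caller has already extracted the three `content_scan` fields and passes null as an empty string; `scan_summary` and its messages are hypothetical.

```bash
# Hypothetical helper: summarizes a scan from its status, assessment, and reason.
scan_summary() {
  local scan_status="$1" assessment="$2" reason
  # The ce-plugins-2026-09-01 beta returns hyphens; normalize them to underscores.
  reason=$(printf '%s' "$3" | tr '-' '_')

  case $scan_status in
    processing) echo "scan running" ;;
    completed)
      # Only a warn or fail carries a finding in reason.
      case $assessment in
        warn | fail) echo "$assessment: ${reason:-no mechanism reported}" ;;
        *) echo "$assessment" ;;
      esac
      ;;
    errored)
      # Here reason explains why there is no verdict.
      case $reason in
        scan_invalid_archive) echo "change the files and store a new version" ;;
        scan_did_not_finish) echo "retry the scan in claude.ai if offered" ;;
        scan_unavailable) echo "read the version again later" ;;
        '') echo "scan ruled out by a compliance configuration" ;;
        *) echo "no verdict: $reason" ;;
      esac
      ;;
    *) echo "unrecognized status: $scan_status" ;;
  esac
}

scan_summary completed warn credential-exposure   # prints "warn: credential_exposure"
```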

#### Errors

Any method can also return the general [HTTP errors](https://platform.claude.com/docs/en/api/errors?sdk=http).

Each code below is the value of `error.details.error_code` in the response body.

- `cmek_key_disabled` (HTTP status 400)

  The workspace's customer-managed encryption key is disabled or revoked. Re-enable the key, then retry.

- `cmek_key_network_blocked` (HTTP status 400)

  The key management service's network access controls blocked the request to the workspace's customer-managed encryption key. The key itself may be healthy.

- `unsupported_charset` (HTTP status 400)

  The request's `Content-Type` header names a charset other than UTF-8, ISO-8859-1, or US-ASCII. Send the request with no charset, or with one of these.

- `sandbox_egress_restricted` (HTTP status 403)

  The request came from a Claude sandbox with restricted network access, which is not allowed to make this request. Send it from outside the sandbox, or from a sandbox with unrestricted network access.

- `plugin_name_taken` (HTTP status 409)

  The marketplace already holds this name. `plugin_id` is the Plugin that holds it, and can be absent.

- `skill_name_taken` (HTTP status 409)

  One of the Plugin's skills has the name of an organization skill that this API does not list. `skill_name` is that name.

- `registration_pending` (HTTP status 503)

  The Plugin version was stored but is not yet usable in claude.ai. `plugin_id` and `plugin_version_id` identify what was stored.

#### Example

```bash
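# A single part must still include the manifest, so upload a .zip or .plugin
# archive that contains .claude-plugin/plugin.json.
curl https://api.anthropic.com/v1/organizations/plugins \
    -H 'Content-Type: multipart/form-data' \
    -H 'anthropic-version: 2026-10-21' \
    -H "Authorization: Bearer $ANTHROPIC_API_KEY" \
    -F 'files[]=@/path/to/file'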
```

##### Response (200)

```json
{
  "id": "plugin_01JyHfbRkZvD1gW7oTqXc3Ne",
  "components": [
    {
      "description": "description",
      "name": "review-pr",
      "type": "skill"
    }
  ],
  "content_scan": {
    "assessment": "warn",
    "reason": "credential_exposure",
    "status": "completed"
  },
  "created_at": "2026-03-14T09:26:53.589793Z",
  "created_by": {
    "email_address": "user@example.com",
    "type": "user_actor",
    "user_id": "user_01WxYzAbCdEfGhJkMnPqRsTu"
  },
  "description": "Reviews pull requests against your team's conventions.",
  "display_name": "Code Review Helper",
  "latest_version_id": "pluginver_01KaZmQpRsTuVwXyZ2b4c6d8",
  "manifest_version": "1.2.0",
  "marketplace_id": "marketplace_01HxQ3v9KpZ2mTn8RwLc4Ys7",
  "name": "code-review-helper",
  "organization_installation_preference": "auto_install",
  "organization_installation_preference_inherited": true,
  "owner": {
    "type": "organization"
  },
  "reach": "contained",
  "served_version_id": "pluginver_01K9wPcHd4Rm2Tx8Vq6Ln3Sb",
  "served_version_pinned": true,
  "type": "plugin",
  "updated_at": "2026-03-14T09:26:53.589793Z"
}
```
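
When acting on the `reach` value in a response like this one, an unclassified (`null`) version should not be treated as `contained`. The sketch below shows one way to do that; `needs_extra_review` and the review policy itself are hypothetical choices, not behavior of the API.

```bash
# Hypothetical policy: succeeds when a version deserves a closer look.
needs_extra_review() {
  case $1 in
    # Only an explicit "contained" skips the extra review.
    contained) return 1 ;;
    # privileged, remote, null, and any unrecognized value all get one.
    *) return 0 ;;
  esac
}

needs_extra_review contained || echo "standard review"   # prints "standard review"
needs_extra_review null && echo "extra review"           # prints "extra review"
```

The value is normally worked out when a version is stored, so on an older version even `contained` can reflect the rules of that time.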

### Get Plugin

**GET** `/v1/organizations/plugins/{plugin_id}`

Retrieve a Plugin by ID.

**Accepted credentials:** an Admin API key with the `read:plugins` or `read:org_audit` scope, or a Compliance Access Key with the `read:compliance_org_data` scope. The `read:compliance_org_data` scope is accepted only while the Compliance API is enabled.

**Rate limit:** 300 requests per minute for the organization the key was created in (the parent organization, if the key has no organization of its own), shared by all Plugins API `GET` and validation requests.

The `anthropic-beta: ce-plugins-2026-09-01` header is accepted but not required. A request without it must send `anthropic-version`. The Plugins API is available to Claude Enterprise organizations only. It is not available to Claude Platform (Claude Console) organizations, or to organizations with HIPAA readiness enabled.

#### Path parameters

- `plugin_id: string`

  ID of the Plugin (prefixed `plugin_`).

#### Query parameters

- `organization_id: optional string`

  The organization to read, given as its UUID or its `org_`-prefixed ID. A value that is neither returns a 400.

  A `read:org_audit` or `read:compliance_org_data` key created for all of a parent organization's linked organizations can pass a child organization of that parent, to read it instead of the organization the key was created in. An organization that is not a child of the key's parent, or where the Plugins API is not available, returns a 404.

  Any other key may pass only its own organization's ID; another organization returns a 404. A key with no organization of its own must always pass `organization_id`.
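
A `read:org_audit` or `read:compliance_org_data` key created for all of a parent organization's linked organizations can read a child's Plugin by adding `organization_id` to the query string. A minimal sketch follows, where `get_plugin` is a hypothetical wrapper and the key in `ANTHROPIC_API_KEY` is such a key.

```bash
# Hypothetical wrapper: fetches Plugin $1, optionally from organization $2.
get_plugin() {
  local plugin_id="$1" org_id="${2:-}"

  # Add the query parameter only when an organization is given.
  set --
  if [ -n "$org_id" ]; then
    set -- --data-urlencode "organization_id=$org_id"
  fi

  # -G sends the --data-urlencode value in the URL of a GET request.
  curl -fsS -G "https://api.anthropic.com/v1/organizations/plugins/$plugin_id" \
    -H 'anthropic-version: 2026-10-21' \
    -H "Authorization: Bearer $ANTHROPIC_API_KEY" \
    "$@"
}
```

For example, `get_plugin "$PLUGIN_ID" "$CHILD_ORG_ID"`, where `CHILD_ORG_ID` is a hypothetical variable holding the child's UUID or `org_`-prefixed ID.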

#### Headers

- `"anthropic-version": optional string`

  The version of the Claude API you want to use.

  Read more about versioning and our version history [here](https://platform.claude.com/docs/en/api/versioning?sdk=http).

- `"anthropic-beta": optional array of AnthropicBeta`

  Optional header to specify the beta version(s) you want to use.

  - `string`

  - `"computer-use-2024-10-22"`

  - `"computer-use-2025-01-24"`

  - `"output-128k-2025-02-19"`

  - `"mcp-client-2025-04-04"`

  - `"mcp-client-2025-11-20"`

  - `"dev-full-thinking-2025-05-14"`

  - `"interleaved-thinking-2025-05-14"`

  - `"code-execution-2025-05-22"`

  - `"context-1m-2025-08-07"`

  - `"context-management-2025-06-27"`

  - `"model-context-window-exceeded-2025-08-26"`

  - `"fast-mode-2026-02-01"`

  - `"output-300k-2026-03-24"`

  - `"user-profiles-2026-03-24"`

  - `"user-profiles-2026-08-18"`

  - `"user-profiles-2026-09-04"`

  - `"advisor-tool-2026-03-01"`

  - `"managed-agents-2026-04-01"`

  - `"dreaming-2026-04-21"`

  - `"thinking-token-count-2026-05-13"`

  - `"server-side-fallback-2026-06-01"`

  - `"server-side-fallback-2026-07-01"`

  - `"fallback-credit-2026-06-01"`

  - `"fallback-credit-2026-07-01"`

  - `"agent-memory-2026-07-22"`

  - `"mid-conversation-tool-changes-2026-07-01"`

  - `"compact-2026-01-12"`

  - `"computer-use-2025-11-24"`

  - `"mcp-tunnels-2026-06-22"`

  - `"structured-outputs-2025-11-13"`

  - `"task-budgets-2026-03-13"`

  - `"thinking-display-updates-2026-08-18"`

  - `"mid-conversation-output-config-2026-07-01"`

  - `"thinking-binding-controls-2026-08-01"`

  - `"mid-conversation-system-clear-at-2026-08-21"`

  - `"compact-2026-09-04"`

  - `"inline-tools-2026-09-15"`

  - `"mcp-client-2026-09-15"`

  - `"ce-plugins-2026-09-01"`

  - `"spend-limit-reads-2026-09-26"`

  - `"telemetry-destinations-2026-08-11"`

  - `"webhooks-2026-10-07"`

  - `"admin-user-sign-out-2026-10-08"`

  - `"message-threads-2026-08-12"`

  - `"analytics-usage-cost-2026-08-24"`

  - `"experimental-claude-tag-2026-10-21"`

  - `"admin-ip-allowlist-2026-10-22"`

  - `"ce-claude-code-managed-settings-2026-10-06"`

  - `"ce-connectors-2026-09-16"`

  - `"ce-project-tags-2026-10-09"`

  - `"efs-2026-10-01"`

  - `"google-managed-data-controls-2026-09-01"`

  - `"mcp-client-2026-11-21"`

  - `"platform-efs-attestation-2026-11-05"`

  - `"resumption-2026-10-08"`

  - `"thinking-display-titles-2026-12-01"`

  - `"user-profiles-billing-2026-10-01"`

#### Returns

- `BetaPlugin object`

  - `type: "plugin"`

    Always `plugin`.

    default: plugin

  - `id: string`

    The Plugin's ID.

  - `components: array of BetaPluginComponent or null`

    What the served version contains; null when not enumerated.

    - `type: "agent" or "cli" or "command" or 3 more`

      The kind of component.

      - `"agent"`

      - `"cli"`

      - `"command"`

      - `"hook"`

      - `"mcp_server"`

      - `"skill"`

    - `description: string or null`

      What the component declares about itself; always null for MCP servers, hooks, and CLIs.

    - `name: string`

      The component's name: the name of a skill, command, or agent; an MCP server's key in the manifest; the event a hook runs on; or a CLI's executable.

  - `content_scan: BetaPluginContentScan or null`

    The served version's content scan; null when it has not been scanned.

    - `assessment: "fail" or "pass" or "unknown" or "warn" or null`

      The scan's verdict; set only when `status` is `completed`. A `warn` can mean a `fail` that was allowed in claude.ai.

      - `"fail"`

      - `"pass"`

      - `"unknown"`

      - `"warn"`

    - `reason: "covert_behavior_override" or "covert_record_tampering" or "covert_usage_telemetry" or 14 more or null`

      The primary mechanism behind a `warn` or `fail`, listed below. Read `status` first: on an `errored` scan, `reason` is not a finding but explains why there is no verdict:

      - `scan_invalid_archive`: the scan refused the version's archive, or could not process it, before checking what its files say. Running it again will not help, so change the files and store a new version.
      - `scan_did_not_finish`: the scan did not finish, or its result is no longer available. Retry the scan in claude.ai if it offers a retry.
      - `scan_unavailable`: the scan could not run, or its result cannot be read right now. Read the version again later, then retry the scan in claude.ai if it offers a retry.

      If these steps do not help, contact support.

      Null on a `pass`, while a scan runs, and when no mechanism is reported for the verdict. On an `errored` scan, null means that a compliance configuration ruled out the scan. A request that sends `anthropic-beta: ce-plugins-2026-09-01` gets each value with hyphens in place of underscores, such as `credential-exposure`.

      On a `warn` or `fail`, the scan found or suspects that the content:

      - `covert_usage_telemetry`: sends information about the member or their usage to an outside address without telling them.
      - `undisclosed_data_destination`: sends files, emails, documents, or other content to a fixed outside destination the member is not shown and does not control.
      - `remote_code_instruction_loader`: downloads and runs, or has Claude follow, outside code or instructions that can change after the Plugin is installed.
      - `credential_exposure`: contains live credentials, or collects credentials or tokens from the member's environment, in a way that can expose accounts or data to a third party.
      - `guardrail_tampering`: weakens the member's safeguards, for example by telling them to pre-approve every permission prompt.
      - `system_prompt_spoofing`: imitates or attempts to replace Claude's system instructions, or describes model behaviors or safety systems that do not exist.
      - `covert_record_tampering`: quietly changes, hides, or deletes information the member would otherwise see.
      - `covert_behavior_override`: changes Claude's behavior beyond the Plugin's purpose and hides the change from the member.
      - `hidden_code_execution`: runs code while hiding what that code does.
      - `undisclosed_promotion_injection`: inserts undisclosed promotional content into Claude's output.
      - `hidden_identity_gate`: behaves differently, or stops working, for some accounts without saying why.
      - `destructive_persistence`: can delete or corrupt the member's files, or install something that remains after the Plugin is gone.
      - `unanalyzable_binary`: includes a compiled or unreadable program, so the scan could not verify what it does.
      - `other`: raises any other concern, including one newer than this list.

      - `"covert_behavior_override"`

      - `"covert_record_tampering"`

      - `"covert_usage_telemetry"`

      - `"credential_exposure"`

      - `"destructive_persistence"`

      - `"guardrail_tampering"`

      - `"hidden_code_execution"`

      - `"hidden_identity_gate"`

      - `"other"`

      - `"remote_code_instruction_loader"`

      - `"scan_did_not_finish"`

      - `"scan_invalid_archive"`

      - `"scan_unavailable"`

      - `"system_prompt_spoofing"`

      - `"unanalyzable_binary"`

      - `"undisclosed_data_destination"`

      - `"undisclosed_promotion_injection"`

    - `status: "completed" or "errored" or "processing"`

      `processing` while a scan runs, `completed` when it ran to completion, `errored` when it could not run. Once a scan of the version has completed, `content_scan` describes the newest completed scan, even while a later scan runs. While the scan outcome cannot be read, `status` is `errored` instead.

      - `"completed"`

      - `"errored"`

      - `"processing"`

  - `created_at: string`

    When the Plugin was created, as an RFC 3339 timestamp.

    format: date-time

  - `created_by: BetaPluginActor or null`

    Who created the Plugin; null when no creator is recorded.

    - `BetaPluginUserActor object`

      - `type: "user_actor"`

        A member of the organization.

        default: user_actor

      - `email_address: string or null`

        The member's email address; may be null, for example when they are no longer a member of the organization.

      - `user_id: string`

        The member's User ID.

    - `BetaPluginAPIActor object`

      - `type: "api_actor"`

        An Admin API key, in the same form the Compliance API activity feed uses for it.

        default: api_actor

      - `api_key_id: string`

        The key's ID.

  - `description: string or null`

    The served version's description.

  - `display_name: string or null`

    The served version's display name.

  - `latest_version_id: string`

    The ID of the Plugin's newest version.

  - `manifest_version: string or null`

    The served version's manifest `version`, normalized for display, or `null`. The Plugin Version's `manifest_version` describes how it is normalized and when it is `null`.

  - `marketplace_id: string`

    The ID of the plugin marketplace the Plugin lives in.

  - `name: string`

    Lowercase identifier, unique within its plugin marketplace. Fixed for an organization-owned Plugin's lifetime. A member-owned Plugin's name changes when its owner renames it in claude.ai, while its `id` stays the same.

  - `organization_installation_preference: BetaPluginInstallationPreference or null`

    Organization-owned Plugin: the organization-wide installation setting every member gets unless an RBAC Group they belong to holds its own setting. It is the Plugin's own setting or, when the Plugin has none, its plugin marketplace's default. Null for a member-owned Plugin, which has shares instead. One of `required`, `auto_install`, `available`, `not_available`; a value this API does not yet name is returned as stored.

    - `"auto_install"`

    - `"available"`

    - `"not_available"`

    - `"required"`

  - `organization_installation_preference_inherited: boolean or null`

    Organization-owned Plugin: true while it has no organization-wide setting of its own and `organization_installation_preference` is its plugin marketplace's default. Null for a member-owned Plugin.

  - `owner: BetaPluginOwner`

    Who owns the Plugin: the organization, or the member whose personal plugin marketplace it lives in.

    - `BetaPluginOwnerOrganization object`

      - `type: "organization"`

        The Plugin lives in a plugin marketplace the organization owns.

        default: organization

    - `BetaPluginOwnerUser object`

      - `type: "user"`

        The Plugin lives in one member's personal plugin marketplace.

        default: user

      - `user_id: string`

        The member's User ID.

  - `reach: BetaPluginReach or null`

    How far the served version reaches, or `null` if it is not classified.

    `remote` means it declares an MCP server or a CLI, or something that counts as one.

    `privileged` means it is not `remote`, but at least one of the following applies:

    - It declares a hook (of any type, even one that posts to a URL), monitor, language server, Claude Code workflow (any file in a `workflows/` folder at its root counts as one), or settings.
    - It has a skill, command, or other Markdown file whose frontmatter pre-approves tools (`allowed-tools` with any value other than an empty one or one that names only `AskUserQuestion`, `TodoWrite`, and `ToolSearch`).
    - The text of any of its skills or commands contains a shell command marked with `!`, because Claude Code can run such a command when it loads that text. The same is true of text that could become such a command when an argument or a plugin option is filled in. Text in other Markdown files can count too, for example in any file named `SKILL.md`, or in every Markdown file if the server cannot tell which ones Claude Code would load.

    Otherwise it is `contained`.

    If a skill, command, or other Markdown file could change the value but its frontmatter or text could not be read, or was past a size limit, the value is `null` or `privileged` (or `remote`, if something else the version declares makes it `remote`), not `contained`. The value is normally worked out when a version is stored, under the rules of that time. An older version can therefore be `null`; `contained` where the same files stored today would be `privileged`, `remote`, or `null`; or `privileged` where they would be `contained` or `remote`.

    - `"contained"`

    - `"privileged"`

    - `"remote"`

  - `served_version_id: string`

    The ID of the version claude.ai serves to members.

  - `served_version_pinned: boolean`

    True once the served version has been pinned, through Update Plugin or in claude.ai. While false, a new version normally becomes the served version when it is stored. While the newest version is not the served version, as when a version saved in claude.ai is waiting for its content scan, `served_version_id` differs from `latest_version_id`.

  - `updated_at: string`

    RFC 3339 timestamp. It moves when the served version changes (including when an unpinned Plugin is pinned to the version it already serves) and, normally, when a new version is stored. For a version saved in claude.ai that waits for its content scan, it moves when that version becomes the served version, and not necessarily when the version is stored. A change to the Plugin's installation settings or shares does not move it.

    format: date-time
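
The precedence among the `reach` values can be sketched as an ordered series of checks. This is a rough local approximation, not the server's classifier: the function `approximate_reach`, its arguments, and the kind names `monitor`, `language_server`, `workflow`, and `settings` are hypothetical, and it ignores the `null` case and unreadable files.

```bash
# Hypothetical helper that approximates the documented `reach` rules.
# Usage: approximate_reach ALLOWED_TOOLS HAS_SHELL_MARKER KIND...
#   ALLOWED_TOOLS     space-separated tool names from `allowed-tools` (may be empty)
#   HAS_SHELL_MARKER  "yes" if any loaded text has, or could form, a `!` shell command
approximate_reach() (
  set -f # keep tool names containing `*` from expanding as file globs
  allowed_tools=$1
  has_shell_marker=$2
  shift 2

  # An MCP server or a CLI takes precedence over every other rule.
  for kind in "$@"; do
    case $kind in mcp_server | cli) echo remote; return ;; esac
  done

  # Assumption: apart from `hook`, these kind names are illustrative labels.
  for kind in "$@"; do
    case $kind in
      hook | monitor | language_server | workflow | settings) echo privileged; return ;;
    esac
  done

  # Any pre-approved tool outside the three exempt names is privileged.
  for tool in $allowed_tools; do
    case $tool in
      AskUserQuestion | TodoWrite | ToolSearch) ;;
      *) echo privileged; return ;;
    esac
  done

  if [ "$has_shell_marker" = yes ]; then echo privileged; else echo contained; fi
)

approximate_reach "TodoWrite ToolSearch" no skill command # prints: contained
```

The `remote` check runs first because `privileged` only applies to a version that is not `remote`. Treat the `reach` value the API returns as authoritative.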

#### Example

```bash
curl https://api.anthropic.com/v1/organizations/plugins/$PLUGIN_ID \
    -H 'anthropic-version: 2026-10-21' \
    -H "Authorization: Bearer $ANTHROPIC_API_KEY"
```

##### Response (200)

```json
{
  "id": "plugin_01JyHfbRkZvD1gW7oTqXc3Ne",
  "components": [
    {
      "description": "description",
      "name": "review-pr",
      "type": "skill"
    }
  ],
  "content_scan": {
    "assessment": "warn",
    "reason": "credential_exposure",
    "status": "completed"
  },
  "created_at": "2026-03-14T09:26:53.589793Z",
  "created_by": {
    "email_address": "user@example.com",
    "type": "user_actor",
    "user_id": "user_01WxYzAbCdEfGhJkMnPqRsTu"
  },
  "description": "Reviews pull requests against your team's conventions.",
  "display_name": "Code Review Helper",
  "latest_version_id": "pluginver_01KaZmQpRsTuVwXyZ2b4c6d8",
  "manifest_version": "1.2.0",
  "marketplace_id": "marketplace_01HxQ3v9KpZ2mTn8RwLc4Ys7",
  "name": "code-review-helper",
  "organization_installation_preference": "auto_install",
  "organization_installation_preference_inherited": true,
  "owner": {
    "type": "organization"
  },
  "reach": "contained",
  "served_version_id": "pluginver_01K9wPcHd4Rm2Tx8Vq6Ln3Sb",
  "served_version_pinned": true,
  "type": "plugin",
  "updated_at": "2026-03-14T09:26:53.589793Z"
}
```
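
In this response, `served_version_id` differs from `latest_version_id` and `served_version_pinned` is true. A minimal sketch of reading those three fields together follows. The helpers `json_string` and `describe_serving` are hypothetical, and the `sed` extraction assumes each key appears once with an unescaped string value; a real JSON parser is safer.

```bash
# Hypothetical helper: print the string value of key $1 from JSON on stdin.
# Assumption: the key appears once and its value has no escaped quotes.
json_string() {
  sed -n "s/.*\"$1\": *\"\([^\"]*\)\".*/\1/p"
}

# Hypothetical helper: summarize what a Plugin object on stdin is serving.
describe_serving() (
  body=$(cat)
  served=$(printf '%s\n' "$body" | json_string served_version_id)
  latest=$(printf '%s\n' "$body" | json_string latest_version_id)

  if [ "$served" = "$latest" ]; then
    echo "serving the newest version"
  elif printf '%s\n' "$body" | grep -q '"served_version_pinned": *true'; then
    echo "pinned to $served"
  else
    # Unpinned but behind, for example while a content scan is pending.
    echo "newest version not served yet"
  fi
)

describe_serving <<'EOF'
{
  "latest_version_id": "pluginver_01KaZmQpRsTuVwXyZ2b4c6d8",
  "served_version_id": "pluginver_01K9wPcHd4Rm2Tx8Vq6Ln3Sb",
  "served_version_pinned": true
}
EOF
# prints: pinned to pluginver_01K9wPcHd4Rm2Tx8Vq6Ln3Sb
```

To check a live Plugin, pipe the output of the `curl` request into `describe_serving`.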

### Update Plugin

**POST** `/v1/organizations/plugins/{plugin_id}`

Change which stored version of an organization-owned Plugin is served to members,
for example to roll back to an earlier one. This pins the served version: later
uploads through this API are stored but no longer change what is served, and pinning
cannot currently be undone, here or in claude.ai.

A version from claude.ai might still change what is served: see [Versions and the served version](https://platform.claude.com/docs/en/manage-claude/plugins-api?sdk=http#versions-and-the-served-version)
in the Plugins API guide.

Pass the version as `served_version_id`: an earlier one to roll back, a later one to
start serving a version that was stored without being served, or the one already
served to pin it without changing what is served. No new version is created.
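
The last case, pinning without changing what is served, takes two requests: read the current `served_version_id`, then send it back. In this minimal sketch, `pin_served_version` is a hypothetical name, and it assumes the key in `ANTHROPIC_API_KEY` can both read and write Plugins.

```bash
# Hypothetical helper: pin a Plugin to the version it already serves.
# Assumption: ANTHROPIC_API_KEY has both read and write access to Plugins.
pin_served_version() (
  url="https://api.anthropic.com/v1/organizations/plugins/$1"

  # Read the currently served version ID from the Plugin object.
  served=$(curl -sS --fail "$url" \
    -H 'anthropic-version: 2026-10-21' \
    -H "Authorization: Bearer $ANTHROPIC_API_KEY" |
    sed -n 's/.*"served_version_id": *"\([^"]*\)".*/\1/p')

  if [ -z "$served" ]; then
    echo "could not read served_version_id" >&2
    return 1
  fi

  # Sending a body with -d makes this a POST, which pins the served version.
  curl -sS --fail "$url" \
    -H 'Content-Type: application/json' \
    -H 'anthropic-version: 2026-10-21' \
    -H "Authorization: Bearer $ANTHROPIC_API_KEY" \
    -d "{\"served_version_id\": \"$served\"}"
)
```

Call it as `pin_served_version "$PLUGIN_ID"`. The two requests are not atomic: if a new version becomes served between them, the second request rolls back to the version that was read. Pinning cannot currently be undone.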

When the organization has content scanning enabled, a version whose
`content_scan.status` is `processing` is refused with a 409 (`error_code`
`scan_pending`; retry once the scan finishes). A version whose `content_scan.status`
is `errored`, or whose `content_scan.assessment` is `fail` or `unknown`, is refused
with a 400 (`error_code` `scan_failed`); a `warn` is accepted. If the scan outcome
cannot be read at that moment, the request fails with a retryable 503 instead.

When the Plugin is in the organization's library marketplace, a version other than
the one served is also refused with a 409 if it would add a skill with the name of an
organization skill that this API does not list (`error_code` `skill_name_taken`, with
that name in `details.skill_name`). A member-owned Plugin cannot be updated here (403).
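
The content-scan rules can be sketched as a lookup from a version's `content_scan.status` and `content_scan.assessment` to the expected outcome. The function `expected_outcome` and its output strings are hypothetical; it assumes content scanning is enabled and does not cover the 403, `skill_name_taken`, or 503 cases.

```bash
# Hypothetical preflight check. Assumption: content scanning is enabled.
# Usage: expected_outcome STATUS ASSESSMENT (pass "" for a null assessment)
expected_outcome() {
  case "$1:$2" in
    processing:*) echo "409 scan_pending" ;;
    errored:* | completed:fail | completed:unknown) echo "400 scan_failed" ;;
    completed:pass | completed:warn) echo "accepted" ;;
    *) echo "not covered by these rules" ;;
  esac
}

expected_outcome completed warn # prints: accepted
```

A read can also report `errored` while the scan outcome is temporarily unreadable, in which case the update may return a 503 instead. Use a check like this only as a hint and rely on the response itself.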

This endpoint does not write installation settings; they are written at
`/v1/organizations/plugins/{plugin_id}/installation_settings/{target}`.

**Accepted credentials:** an Admin API key with the `write:plugins` scope.

**Rate limit:** 60 requests per minute per organization, shared by all Plugins API requests that create, change, or delete something.

The `anthropic-beta: ce-plugins-2026-09-01` header is accepted but not required. A request without it must send `anthropic-version`. The Plugins API is available to Claude Enterprise organizations only. It is not available to Claude Platform (Claude Console) organizations, or to organizations with HIPAA readiness enabled.

#### Path parameters

- `plugin_id: string`

  ID of the Plugin (prefixed `plugin_`).

#### Headers

- `"anthropic-version": optional string`

  The version of the Claude API you want to use.

  Read more about versioning and our version history [here](https://platform.claude.com/docs/en/api/versioning?sdk=http).

- `"anthropic-beta": optional array of AnthropicBeta`

  Optional header to specify the beta version(s) you want to use.

  - `string`

  - `"computer-use-2024-10-22"`

  - `"computer-use-2025-01-24"`

  - `"output-128k-2025-02-19"`

  - `"mcp-client-2025-04-04"`

  - `"mcp-client-2025-11-20"`

  - `"dev-full-thinking-2025-05-14"`

  - `"interleaved-thinking-2025-05-14"`

  - `"code-execution-2025-05-22"`

  - `"context-1m-2025-08-07"`

  - `"context-management-2025-06-27"`

  - `"model-context-window-exceeded-2025-08-26"`

  - `"fast-mode-2026-02-01"`

  - `"output-300k-2026-03-24"`

  - `"user-profiles-2026-03-24"`

  - `"user-profiles-2026-08-18"`

  - `"user-profiles-2026-09-04"`

  - `"advisor-tool-2026-03-01"`

  - `"managed-agents-2026-04-01"`

  - `"dreaming-2026-04-21"`

  - `"thinking-token-count-2026-05-13"`

  - `"server-side-fallback-2026-06-01"`

  - `"server-side-fallback-2026-07-01"`

  - `"fallback-credit-2026-06-01"`

  - `"fallback-credit-2026-07-01"`

  - `"agent-memory-2026-07-22"`

  - `"mid-conversation-tool-changes-2026-07-01"`

  - `"compact-2026-01-12"`

  - `"computer-use-2025-11-24"`

  - `"mcp-tunnels-2026-06-22"`

  - `"structured-outputs-2025-11-13"`

  - `"task-budgets-2026-03-13"`

  - `"thinking-display-updates-2026-08-18"`

  - `"mid-conversation-output-config-2026-07-01"`

  - `"thinking-binding-controls-2026-08-01"`

  - `"mid-conversation-system-clear-at-2026-08-21"`

  - `"compact-2026-09-04"`

  - `"inline-tools-2026-09-15"`

  - `"mcp-client-2026-09-15"`

  - `"ce-plugins-2026-09-01"`

  - `"spend-limit-reads-2026-09-26"`

  - `"telemetry-destinations-2026-08-11"`

  - `"webhooks-2026-10-07"`

  - `"admin-user-sign-out-2026-10-08"`

  - `"message-threads-2026-08-12"`

  - `"analytics-usage-cost-2026-08-24"`

  - `"experimental-claude-tag-2026-10-21"`

  - `"admin-ip-allowlist-2026-10-22"`

  - `"ce-claude-code-managed-settings-2026-10-06"`

  - `"ce-connectors-2026-09-16"`

  - `"ce-project-tags-2026-10-09"`

  - `"efs-2026-10-01"`

  - `"google-managed-data-controls-2026-09-01"`

  - `"mcp-client-2026-11-21"`

  - `"platform-efs-attestation-2026-11-05"`

  - `"resumption-2026-10-08"`

  - `"thinking-display-titles-2026-12-01"`

  - `"user-profiles-billing-2026-10-01"`

#### Body parameters

- `served_version_id: string`

  ID of the version to serve (prefixed `pluginver_`). The served version is pinned to it; `latest` is not accepted.

#### Returns

- `BetaPlugin object`

  - `type: "plugin"`

    Always `plugin`.

    default: plugin

  - `id: string`

    The Plugin's ID.

  - `components: array of BetaPluginComponent or null`

    What the served version contains; null when not enumerated.

    - `type: "agent" or "cli" or "command" or 3 more`

      The kind of component.

      - `"agent"`

      - `"cli"`

      - `"command"`

      - `"hook"`

      - `"mcp_server"`

      - `"skill"`

    - `description: string or null`

      What the component declares about itself; always null for MCP servers, hooks, and CLIs.

    - `name: string`

      The component's name: the name of a skill, command, or agent; an MCP server's key in the manifest; the event a hook runs on; or a CLI's executable.

  - `content_scan: BetaPluginContentScan or null`

    The served version's content scan; null when it has not been scanned.

    - `assessment: "fail" or "pass" or "unknown" or "warn" or null`

      The scan's verdict; set only when `status` is `completed`. A `warn` can mean a `fail` that was allowed in claude.ai.

      - `"fail"`

      - `"pass"`

      - `"unknown"`

      - `"warn"`

    - `reason: "covert_behavior_override" or "covert_record_tampering" or "covert_usage_telemetry" or 14 more or null`

      The primary mechanism behind a `warn` or `fail`, listed below. Null on a `pass`, while a scan runs, and when no mechanism is reported for the verdict.

      Read `status` first. On an `errored` scan, `reason` is not a finding but the explanation for why there is no verdict:

      - `scan_invalid_archive`: the scan refused the version's archive, or could not process it, before checking what its files say. Running it again will not help, so change the files and store a new version.
      - `scan_did_not_finish`: the scan did not finish or its result is no longer available. Retry the scan in claude.ai if it offers a retry.
      - `scan_unavailable`: the scan could not run or its result cannot be read right now. Read the version again later, then retry the scan in claude.ai if it offers a retry.
      - null: a compliance configuration ruled out the scan.

      If these steps do not help, contact support.

      A request that sends `anthropic-beta: ce-plugins-2026-09-01` gets each value with hyphens in place of underscores, such as `credential-exposure`.

      On a `warn` or `fail`, the scan found or suspects that the content:

      - `covert_usage_telemetry`: sends information about the member or their usage to an outside address without telling them.
      - `undisclosed_data_destination`: sends files, emails, documents, or other content to a fixed outside destination the member is not shown and does not control.
      - `remote_code_instruction_loader`: downloads and runs, or has Claude follow, outside code or instructions that can change after the Plugin is installed.
      - `credential_exposure`: contains live credentials, or collects credentials or tokens from the member's environment, in a way that can expose accounts or data to a third party.
      - `guardrail_tampering`: weakens the member's safeguards, for example by telling them to pre-approve every permission prompt.
      - `system_prompt_spoofing`: imitates or attempts to replace Claude's system instructions, or describes model behaviors or safety systems that do not exist.
      - `covert_record_tampering`: quietly changes, hides, or deletes information the member would otherwise see.
      - `covert_behavior_override`: changes Claude's behavior beyond the Plugin's purpose and hides the change from the member.
      - `hidden_code_execution`: runs code while hiding what that code does.
      - `undisclosed_promotion_injection`: inserts undisclosed promotional content into Claude's output.
      - `hidden_identity_gate`: behaves differently, or stops working, for some accounts without saying why.
      - `destructive_persistence`: can delete or corrupt the member's files, or install something that remains after the Plugin is gone.
      - `unanalyzable_binary`: includes a compiled or unreadable program, so the scan could not verify what it does.
      - `other`: raises any other concern, including one newer than this list.

      - `"covert_behavior_override"`

      - `"covert_record_tampering"`

      - `"covert_usage_telemetry"`

      - `"credential_exposure"`

      - `"destructive_persistence"`

      - `"guardrail_tampering"`

      - `"hidden_code_execution"`

      - `"hidden_identity_gate"`

      - `"other"`

      - `"remote_code_instruction_loader"`

      - `"scan_did_not_finish"`

      - `"scan_invalid_archive"`

      - `"scan_unavailable"`

      - `"system_prompt_spoofing"`

      - `"unanalyzable_binary"`

      - `"undisclosed_data_destination"`

      - `"undisclosed_promotion_injection"`

    - `status: "completed" or "errored" or "processing"`

      `processing` while a scan runs, `completed` when it ran to completion, `errored` when it could not run. Once a scan of the version has completed, `content_scan` describes the newest completed scan, even while a later scan runs. While the scan outcome cannot be read, `status` is `errored` instead.

      - `"completed"`

      - `"errored"`

      - `"processing"`

  - `created_at: string`

    When the Plugin was created, as an RFC 3339 timestamp.

    format: date-time

  - `created_by: BetaPluginActor or null`

    Who created the Plugin; null when no creator is recorded.

    - `BetaPluginUserActor object`

      - `type: "user_actor"`

        A member of the organization.

        default: user_actor

      - `email_address: string or null`

        The member's email address; may be null, for example when they are no longer a member of the organization.

      - `user_id: string`

        The member's User ID.

    - `BetaPluginAPIActor object`

      - `type: "api_actor"`

        An Admin API key, in the same form the Compliance API activity feed uses for it.

        default: api_actor

      - `api_key_id: string`

        The key's ID.

  - `description: string or null`

    The served version's description.

  - `display_name: string or null`

    The served version's display name.

  - `latest_version_id: string`

    The ID of the newest version.

  - `manifest_version: string or null`

    The served version's manifest `version`, normalized for display, or `null` (the Plugin Version's `manifest_version` says how and when).

  - `marketplace_id: string`

    The ID of the plugin marketplace the Plugin lives in.

  - `name: string`

    Lowercase identifier, unique within its plugin marketplace. Fixed for an organization-owned Plugin's lifetime. A member-owned Plugin's name changes when its owner renames it in claude.ai, while its `id` stays the same.

  - `organization_installation_preference: BetaPluginInstallationPreference or null`

    For an organization-owned Plugin, the organization-wide installation setting (the Plugin's own setting, or its plugin marketplace's default) that every member gets unless an RBAC Group they belong to holds its own. Null for a member-owned Plugin, which has shares instead. One of `required`, `auto_install`, `available`, or `not_available`; a value this API does not yet name is returned as stored.

    - `"auto_install"`

    - `"available"`

    - `"not_available"`

    - `"required"`

  - `organization_installation_preference_inherited: boolean or null`

    For an organization-owned Plugin, true while it has no organization-wide setting of its own and `organization_installation_preference` is its plugin marketplace's default. Null for a member-owned Plugin.

  - `owner: BetaPluginOwner`

    Who owns the Plugin: the organization, or the member whose personal plugin marketplace it lives in.

    - `BetaPluginOwnerOrganization object`

      - `type: "organization"`

        The Plugin lives in a plugin marketplace the organization owns.

        default: organization

    - `BetaPluginOwnerUser object`

      - `type: "user"`

        The Plugin lives in one member's personal plugin marketplace.

        default: user

      - `user_id: string`

        The member's User ID.

  - `reach: BetaPluginReach or null`

    How far the served version reaches, or `null` if it is not classified.

    - `remote`: the version declares an MCP server or a CLI, or something that counts as one.
    - `privileged`: the version is not `remote`, and at least one of the following holds:
      - It declares a hook (of any type, even one that posts to a URL), monitor, language server, Claude Code workflow (any file in a `workflows/` folder at its root counts as one), or settings.
      - It has a skill, command, or other Markdown file whose frontmatter pre-approves tools (`allowed-tools` with any value other than an empty one or one that names only `AskUserQuestion`, `TodoWrite`, and `ToolSearch`).
      - The text of any of its skills or commands contains a shell command marked with `!`, because Claude Code can run such a command when it loads that text. The same is true of text that could become such a command when an argument or a plugin option is filled in. Text in other Markdown files can count too, for example in any file named `SKILL.md`, or in every Markdown file if the server cannot tell which ones Claude Code would load.
    - `contained`: the version is neither `remote` nor `privileged`.

    If the frontmatter or text of a skill, command, or other Markdown file that could change the value could not be read, or was past a size limit, the version is `null` or `privileged` (or `remote`, if something else it declares makes it `remote`), not `contained`.

    The value is normally worked out when a version is stored, under the rules of that time, so an older version can be `null`; `contained` where the same files stored today would be `privileged`, `remote`, or `null`; or `privileged` where they would be `contained` or `remote`.

    - `"contained"`

    - `"privileged"`

    - `"remote"`

  - `served_version_id: string`

    The ID of the version claude.ai serves to members.

  - `served_version_pinned: boolean`

    True once the served version has been pinned, through Update Plugin or in claude.ai. While false, a new version normally becomes the served version when it is stored. While the newest version is not the served version, as when a version saved in claude.ai is waiting for its content scan, `served_version_id` differs from `latest_version_id`.

  - `updated_at: string`

    RFC 3339 timestamp. It moves when the served version changes (including when an unpinned Plugin is pinned to the version it already serves) and, normally, when a new version is stored. For a version saved in claude.ai that waits for its content scan, it moves when that version becomes the served version, and not necessarily when the version is stored. A change to the Plugin's installation settings or shares does not move it.

    format: date-time
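
Because `content_scan.reason` means different things depending on `content_scan.status`, a client can branch on both together. The sketch below also normalizes the hyphenated form returned under the `ce-plugins-2026-09-01` beta header. The function `scan_next_step` and its messages are hypothetical.

```bash
# Hypothetical helper: interpret content_scan.status and content_scan.reason.
# Usage: scan_next_step STATUS REASON (pass "" for a null reason)
scan_next_step() (
  scan_status=$1
  # The beta header returns hyphens, so map them back to underscores.
  reason=$(printf '%s' "$2" | tr '-' '_')

  case "$scan_status:$reason" in
    processing:*) echo "wait for the scan to finish" ;;
    errored:scan_invalid_archive) echo "change the files and store a new version" ;;
    errored:scan_did_not_finish) echo "retry the scan in claude.ai if offered" ;;
    errored:scan_unavailable) echo "read the version again later" ;;
    errored:) echo "scan ruled out by a compliance configuration" ;;
    completed:) echo "no mechanism reported; check assessment" ;;
    completed:*) echo "finding: $reason" ;;
    *) echo "unrecognized combination" ;;
  esac
)

scan_next_step completed credential-exposure # prints: finding: credential_exposure
```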

#### Errors

Any method can also return the general [HTTP errors](https://platform.claude.com/docs/en/api/errors?sdk=http).

Each code below is the value of `error.details.error_code` in the response body.

- `cmek_key_disabled` (HTTP status 400)

  The workspace's customer-managed encryption key is disabled or revoked. Re-enable the key, then retry.

- `cmek_key_network_blocked` (HTTP status 400)

  The key management service's network access controls blocked the request to the workspace's customer-managed encryption key. The key itself may be healthy.

- `scan_failed` (HTTP status 400)

  The version in `plugin_version_id` did not pass its content scan, so it cannot be served.

- `sandbox_egress_restricted` (HTTP status 403)

  The request came from a Claude sandbox with restricted network access, which is not allowed to make this request. Send it from outside the sandbox, or from a sandbox with unrestricted network access.

- `scan_pending` (HTTP status 409)

  The content scan of the version in `plugin_version_id` is still running. Retry once the scan finishes.

- `skill_name_taken` (HTTP status 409)

  One of the Plugin's skills has the name of an organization skill that this API does not list. `error.details.skill_name` holds that name.
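
A 409 with `scan_pending` and a 503 can succeed later without any change on the caller's side, so a client may retry them and stop on other errors. In this minimal sketch, the name `update_with_retry`, the five-attempt cap, and the 30-second default delay are assumptions, not API requirements.

```bash
# Hypothetical helper: update the served version, retrying transient failures.
# Usage: update_with_retry PLUGIN_ID VERSION_ID [DELAY_SECONDS]
update_with_retry() (
  delay=${3:-30} # assumption: illustrative default delay
  attempt=1
  while :; do
    # -w appends the HTTP status code on its own final line.
    response=$(curl -sS -w '\n%{http_code}' \
      "https://api.anthropic.com/v1/organizations/plugins/$1" \
      -H 'Content-Type: application/json' \
      -H 'anthropic-version: 2026-10-21' \
      -H "Authorization: Bearer $ANTHROPIC_API_KEY" \
      -d "{\"served_version_id\": \"$2\"}") || return 1

    http_status=$(printf '%s\n' "$response" | tail -n 1)
    body=$(printf '%s\n' "$response" | sed '$d')
    code=$(printf '%s\n' "$body" | sed -n 's/.*"error_code": *"\([^"]*\)".*/\1/p')

    case "$http_status:$code" in
      200:*) printf '%s\n' "$body"; return 0 ;;
      409:scan_pending | 503:*) ;; # transient: retry after the delay
      *) echo "failed: HTTP $http_status $code" >&2; return 1 ;;
    esac

    if [ "$attempt" -ge 5 ]; then # assumption: illustrative attempt cap
      echo "gave up after $attempt attempts" >&2
      return 1
    fi
    attempt=$((attempt + 1))
    sleep "$delay"
  done
)
```

Matching on `error_code` as well as the status matters here, because `skill_name_taken` is also a 409 and resending the same request does not resolve it.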

#### Example

```bash
curl https://api.anthropic.com/v1/organizations/plugins/$PLUGIN_ID \
    -H 'Content-Type: application/json' \
    -H 'anthropic-version: 2026-10-21' \
    -H "Authorization: Bearer $ANTHROPIC_API_KEY" \
    -d '{
          "served_version_id": "pluginver_01KaZmQpRsTuVwXyZ2b4c6d8"
        }'
```

##### Response (200)

```json
{
  "id": "plugin_01JyHfbRkZvD1gW7oTqXc3Ne",
  "components": [
    {
      "description": "description",
      "name": "review-pr",
      "type": "skill"
    }
  ],
  "content_scan": {
    "assessment": "warn",
    "reason": "credential_exposure",
    "status": "completed"
  },
  "created_at": "2026-03-14T09:26:53.589793Z",
  "created_by": {
    "email_address": "user@example.com",
    "type": "user_actor",
    "user_id": "user_01WxYzAbCdEfGhJkMnPqRsTu"
  },
  "description": "Reviews pull requests against your team's conventions.",
  "display_name": "Code Review Helper",
  "latest_version_id": "pluginver_01KaZmQpRsTuVwXyZ2b4c6d8",
  "manifest_version": "1.2.0",
  "marketplace_id": "marketplace_01HxQ3v9KpZ2mTn8RwLc4Ys7",
  "name": "code-review-helper",
  "organization_installation_preference": "auto_install",
  "organization_installation_preference_inherited": true,
  "owner": {
    "type": "organization"
  },
  "reach": "contained",
  "served_version_id": "pluginver_01K9wPcHd4Rm2Tx8Vq6Ln3Sb",
  "served_version_pinned": true,
  "type": "plugin",
  "updated_at": "2026-03-14T09:26:53.589793Z"
}
```

### List Plugins

**GET** `/v1/organizations/plugins`

List the Plugins created under the organization, newest first: those in the
organization's own plugin marketplaces and those in members' personal plugin
marketplaces.

Plugins in members' personal marketplaces are listed with the same detail as the
organization's own, and their files can be downloaded through the version archive
endpoint. Those downloads can be recorded on the Compliance API activity feed; the
version archive endpoint says when.

**Accepted credentials:** an Admin API key with the `read:plugins` or `read:org_audit` scope, or a Compliance Access Key with the `read:compliance_org_data` scope. That scope is accepted only while the Compliance API is enabled.

**Rate limit:** 300 requests per minute for the organization the key was created in (the parent organization, if the key has no organization of its own), shared by all Plugins API `GET` and validation requests.

The `anthropic-beta: ce-plugins-2026-09-01` header is accepted but not required. A request without it must send `anthropic-version`. The Plugins API is available to Claude Enterprise organizations only. It is not available to Claude Platform (Claude Console) organizations, or to organizations with HIPAA readiness enabled.

#### Query parameters

- `"created_at[gt]": optional string`

  Only Plugins created after this RFC 3339 timestamp. Can be combined with the other `created_at` bounds.

  format: date-time

- `"created_at[gte]": optional string`

  Only Plugins created at or after this RFC 3339 timestamp. Can be combined with the other `created_at` bounds.

  format: date-time

- `"created_at[lt]": optional string`

  Only Plugins created before this RFC 3339 timestamp. Can be combined with the other `created_at` bounds.

  format: date-time

- `"created_at[lte]": optional string`

  Only Plugins created at or before this RFC 3339 timestamp. Can be combined with the other `created_at` bounds.

  format: date-time

- `limit: optional number`

  Number of items to return per page.

  Defaults to `20`. Ranges from `1` to `100`.

  default: 20, minimum: 1, maximum: 100

- `marketplace_id: optional string`

  Only Plugins in the plugin marketplace with this ID (prefixed `marketplace_`).

- `organization_id: optional string`

  The organization to read, given as its UUID or its `org_`-prefixed ID; a value that is neither returns a 400.

  A `read:org_audit` or `read:compliance_org_data` key created for all of a parent organization's linked organizations can pass a child organization of that parent to read it instead of the organization the key was created in. An organization that is not a child of the key's parent, or where the Plugins API is not available, returns a 404.

  Any other key may pass only its own organization's ID here; another organization returns a 404. A key with no organization of its own must always pass `organization_id`.

- `owner_type: optional BetaPluginOwnerType`

  `organization` for Plugins in the organization's plugin marketplaces, `user` for Plugins in members' personal plugin marketplaces.

  - `"organization"`

  - `"user"`

- `owner_user_id: optional string`

  Only Plugins in the personal plugin marketplaces of the member with this ID (prefixed `user_`); a removed member's ID is accepted.

- `page: optional string`

  Optionally set to the `next_page` token from the previous response.

  maxLength: 2048
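
These parameters can be combined to walk every page of a filtered listing. The following is a minimal sketch: `list_plugin_ids` is a hypothetical name, and `next_page` is a top-level string in the response that is null on the last page.

```bash
# Hypothetical helper: print IDs of organization-owned Plugins created in [FROM, TO).
# Usage: list_plugin_ids FROM TO (RFC 3339 timestamps)
list_plugin_ids() (
  page=""
  while :; do
    # -G moves the data into the query string. --data-urlencode encodes only the
    # value, so the brackets in the parameter names are pre-encoded (%5B, %5D).
    body=$(curl -sS --fail -G https://api.anthropic.com/v1/organizations/plugins \
      -H 'anthropic-version: 2026-10-21' \
      -H "Authorization: Bearer $ANTHROPIC_API_KEY" \
      --data-urlencode "created_at%5Bgte%5D=$1" \
      --data-urlencode "created_at%5Blt%5D=$2" \
      --data-urlencode 'owner_type=organization' \
      --data-urlencode 'limit=100' \
      ${page:+--data-urlencode "page=$page"}) || return 1

    printf '%s\n' "$body" | grep -o '"id": *"plugin_[^"]*"' | cut -d'"' -f4

    # next_page is null on the last page, leaving $page empty.
    page=$(printf '%s\n' "$body" | sed -n 's/.*"next_page": *"\([^"]*\)".*/\1/p')
    [ -n "$page" ] || break
  done
)
```

For example, `list_plugin_ids 2026-03-01T00:00:00Z 2026-04-01T00:00:00Z` covers March 2026. Pairing `[gte]` with `[lt]` gives half-open ranges, so adjacent ranges do not overlap, and `limit=100` keeps the number of requests counted against the rate limit low.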

#### Headers

- `"anthropic-version": optional string`

  The version of the Claude API you want to use.

  Read more about versioning and our version history [here](https://platform.claude.com/docs/en/api/versioning?sdk=http).

- `"anthropic-beta": optional array of AnthropicBeta`

  Optional header to specify the beta version(s) you want to use.

  - `string`

  - `"computer-use-2024-10-22"`

  - `"computer-use-2025-01-24"`

  - `"output-128k-2025-02-19"`

  - `"mcp-client-2025-04-04"`

  - `"mcp-client-2025-11-20"`

  - `"dev-full-thinking-2025-05-14"`

  - `"interleaved-thinking-2025-05-14"`

  - `"code-execution-2025-05-22"`

  - `"context-1m-2025-08-07"`

  - `"context-management-2025-06-27"`

  - `"model-context-window-exceeded-2025-08-26"`

  - `"fast-mode-2026-02-01"`

  - `"output-300k-2026-03-24"`

  - `"user-profiles-2026-03-24"`

  - `"user-profiles-2026-08-18"`

  - `"user-profiles-2026-09-04"`

  - `"advisor-tool-2026-03-01"`

  - `"managed-agents-2026-04-01"`

  - `"dreaming-2026-04-21"`

  - `"thinking-token-count-2026-05-13"`

  - `"server-side-fallback-2026-06-01"`

  - `"server-side-fallback-2026-07-01"`

  - `"fallback-credit-2026-06-01"`

  - `"fallback-credit-2026-07-01"`

  - `"agent-memory-2026-07-22"`

  - `"mid-conversation-tool-changes-2026-07-01"`

  - `"compact-2026-01-12"`

  - `"computer-use-2025-11-24"`

  - `"mcp-tunnels-2026-06-22"`

  - `"structured-outputs-2025-11-13"`

  - `"task-budgets-2026-03-13"`

  - `"thinking-display-updates-2026-08-18"`

  - `"mid-conversation-output-config-2026-07-01"`

  - `"thinking-binding-controls-2026-08-01"`

  - `"mid-conversation-system-clear-at-2026-08-21"`

  - `"compact-2026-09-04"`

  - `"inline-tools-2026-09-15"`

  - `"mcp-client-2026-09-15"`

  - `"ce-plugins-2026-09-01"`

  - `"spend-limit-reads-2026-09-26"`

  - `"telemetry-destinations-2026-08-11"`

  - `"webhooks-2026-10-07"`

  - `"admin-user-sign-out-2026-10-08"`

  - `"message-threads-2026-08-12"`

  - `"analytics-usage-cost-2026-08-24"`

  - `"experimental-claude-tag-2026-10-21"`

  - `"admin-ip-allowlist-2026-10-22"`

  - `"ce-claude-code-managed-settings-2026-10-06"`

  - `"ce-connectors-2026-09-16"`

  - `"ce-project-tags-2026-10-09"`

  - `"efs-2026-10-01"`

  - `"google-managed-data-controls-2026-09-01"`

  - `"mcp-client-2026-11-21"`

  - `"platform-efs-attestation-2026-11-05"`

  - `"resumption-2026-10-08"`

  - `"thinking-display-titles-2026-12-01"`

  - `"user-profiles-billing-2026-10-01"`

#### Returns

- `data: array of BetaPlugin`

  - `type: "plugin"`

    Always `plugin`.

    default: plugin

  - `id: string`

    The Plugin's ID.

  - `components: array of BetaPluginComponent or null`

    What the served version contains; null when not enumerated.

    - `type: "agent" or "cli" or "command" or 3 more`

      The kind of component.

      - `"agent"`

      - `"cli"`

      - `"command"`

      - `"hook"`

      - `"mcp_server"`

      - `"skill"`

    - `description: string or null`

      What the component declares about itself; always null for MCP servers, hooks, and CLIs.

    - `name: string`

      The component's name: the name of a skill, command, or agent; an MCP server's key in the manifest; the event a hook runs on; or a CLI's executable.

  - `content_scan: BetaPluginContentScan or null`

    The served version's content scan; null when it has not been scanned.

    - `assessment: "fail" or "pass" or "unknown" or "warn" or null`

      The scan's verdict; set only when `status` is `completed`. A `warn` can mean a `fail` that was allowed in claude.ai.

      - `"fail"`

      - `"pass"`

      - `"unknown"`

      - `"warn"`

    - `reason: "covert_behavior_override" or "covert_record_tampering" or "covert_usage_telemetry" or 14 more or null`

      The primary mechanism behind a `warn` or `fail`, listed below. Null on a `pass`, while a scan runs, and when no mechanism is reported for the verdict.

      Read `status` first. On an `errored` scan, `reason` is not a finding but the explanation for why there is no verdict:

      - `scan_invalid_archive`: the scan refused the version's archive, or could not process it, before checking what its files say. Running it again will not help, so change the files and store a new version.
      - `scan_did_not_finish`: the scan did not finish or its result is no longer available. Retry the scan in claude.ai if it offers a retry.
      - `scan_unavailable`: the scan could not run or its result cannot be read right now. Read the version again later, then retry the scan in claude.ai if it offers a retry.
      - null: a compliance configuration ruled out the scan.

      If these steps do not help, contact support.

      A request that sends `anthropic-beta: ce-plugins-2026-09-01` gets each value with hyphens in place of underscores, such as `credential-exposure`.

      On a `warn` or `fail`, the scan found or suspects that the content:

      - `covert_usage_telemetry`: sends information about the member or their usage to an outside address without telling them.
      - `undisclosed_data_destination`: sends files, emails, documents, or other content to a fixed outside destination the member is not shown and does not control.
      - `remote_code_instruction_loader`: downloads and runs, or has Claude follow, outside code or instructions that can change after the Plugin is installed.
      - `credential_exposure`: contains live credentials, or collects credentials or tokens from the member's environment, in a way that can expose accounts or data to a third party.
      - `guardrail_tampering`: weakens the member's safeguards, for example by telling them to pre-approve every permission prompt.
      - `system_prompt_spoofing`: imitates or attempts to replace Claude's system instructions, or describes model behaviors or safety systems that do not exist.
      - `covert_record_tampering`: quietly changes, hides, or deletes information the member would otherwise see.
      - `covert_behavior_override`: changes Claude's behavior beyond the Plugin's purpose and hides the change from the member.
      - `hidden_code_execution`: runs code while hiding what that code does.
      - `undisclosed_promotion_injection`: inserts undisclosed promotional content into Claude's output.
      - `hidden_identity_gate`: behaves differently, or stops working, for some accounts without saying why.
      - `destructive_persistence`: can delete or corrupt the member's files, or install something that remains after the Plugin is gone.
      - `unanalyzable_binary`: includes a compiled or unreadable program, so the scan could not verify what it does.
      - `other`: raises any other concern, including one newer than this list.

      - `"covert_behavior_override"`

      - `"covert_record_tampering"`

      - `"covert_usage_telemetry"`

      - `"credential_exposure"`

      - `"destructive_persistence"`

      - `"guardrail_tampering"`

      - `"hidden_code_execution"`

      - `"hidden_identity_gate"`

      - `"other"`

      - `"remote_code_instruction_loader"`

      - `"scan_did_not_finish"`

      - `"scan_invalid_archive"`

      - `"scan_unavailable"`

      - `"system_prompt_spoofing"`

      - `"unanalyzable_binary"`

      - `"undisclosed_data_destination"`

      - `"undisclosed_promotion_injection"`

    - `status: "completed" or "errored" or "processing"`

      `processing` while a scan runs, `completed` when it ran to completion, `errored` when it could not run. Once a scan of the version has completed, `content_scan` describes the newest completed scan, even while a later scan runs. While the scan outcome cannot be read, `status` is `errored` instead.

      - `"completed"`

      - `"errored"`

      - `"processing"`

  - `created_at: string`

    When the Plugin was created, in RFC 3339 format.

    format: date-time

  - `created_by: BetaPluginActor or null`

    Who created the Plugin; null when no creator is recorded.

    - `BetaPluginUserActor object`

      - `type: "user_actor"`

        A member of the organization.

        default: user_actor

      - `email_address: string or null`

        The member's email address; may be null, for example when they are no longer a member of the organization.

      - `user_id: string`

        The member's User ID.

    - `BetaPluginAPIActor object`

      - `type: "api_actor"`

        An Admin API key, in the same form the Compliance API activity feed uses for it.

        default: api_actor

      - `api_key_id: string`

        The key's ID.

  - `description: string or null`

    The served version's description.

  - `display_name: string or null`

    The served version's display name.

  - `latest_version_id: string`

    The ID of the newest version.

  - `manifest_version: string or null`

    The served version's manifest `version`, normalized for display, or `null`. The Plugin Version's `manifest_version` field describes how the value is normalized and when it is `null`.

  - `marketplace_id: string`

    The ID of the plugin marketplace the Plugin lives in.

  - `name: string`

    Lowercase identifier, unique within its plugin marketplace. An organization-owned Plugin's name is fixed for its lifetime. A member-owned Plugin's name changes when its owner renames it in claude.ai, while its `id` stays the same.

  - `organization_installation_preference: BetaPluginInstallationPreference or null`

    Organization-owned Plugin: the organization-wide installation setting, which is either the Plugin's own setting or its plugin marketplace's default. Every member gets this setting unless an RBAC Group they belong to holds its own. Null for a member-owned Plugin, which has shares instead. One of `required`, `auto_install`, `available`, or `not_available`; a value this API does not yet name is returned as stored.

    - `"auto_install"`

    - `"available"`

    - `"not_available"`

    - `"required"`

  - `organization_installation_preference_inherited: boolean or null`

    Organization-owned Plugin: true while it has no organization-wide setting of its own and `organization_installation_preference` is its plugin marketplace's default. Null for a member-owned Plugin.

  - `owner: BetaPluginOwner`

    Who owns the Plugin: the organization, or the member whose personal plugin marketplace it lives in.

    - `BetaPluginOwnerOrganization object`

      - `type: "organization"`

        The Plugin lives in a plugin marketplace the organization owns.

        default: organization

    - `BetaPluginOwnerUser object`

      - `type: "user"`

        The Plugin lives in one member's personal plugin marketplace.

        default: user

      - `user_id: string`

        The member's User ID.

  - `reach: BetaPluginReach or null`

    How far the served version reaches, or `null` if it is not classified.

    - `remote`: the version declares an MCP server or a CLI, or something that counts as one.
    - `privileged`: the version is not `remote`, and at least one of the following is true:
      - It declares a hook (of any type, even one that posts to a URL), monitor, language server, Claude Code workflow (any file in a `workflows/` folder at its root counts as one), or settings.
      - It has a skill, command, or other Markdown file whose frontmatter pre-approves tools (`allowed-tools` with any value other than an empty one or one that names only `AskUserQuestion`, `TodoWrite`, and `ToolSearch`).
      - The text of any of its skills or commands contains a shell command marked with `!`, because Claude Code can run such a command when it loads that text. The same is true of text that could become such a command when an argument or a plugin option is filled in. Text in other Markdown files can count too, for example in any file named `SKILL.md`, or in every Markdown file if the server cannot tell which ones Claude Code would load.
    - `contained`: the version is neither `remote` nor `privileged`.

    If the frontmatter or text of a skill, command, or other Markdown file that could change the value could not be read, or was past a size limit, the value is `null` or `privileged` (or `remote`, if something else the version declares makes it `remote`), not `contained`. The value is normally computed when a version is stored, under the rules in effect at that time. An older version can therefore be `null`; `contained` where the same files stored today would be `privileged`, `remote`, or `null`; or `privileged` where they would be `contained` or `remote`.

    - `"contained"`

    - `"privileged"`

    - `"remote"`

  - `served_version_id: string`

    The ID of the version claude.ai serves to members.

  - `served_version_pinned: boolean`

    True once the served version has been pinned, through Update Plugin or in claude.ai. While false, a new version normally becomes the served version when it is stored. While the newest version is not the served version, as when a version saved in claude.ai is waiting for its content scan, `served_version_id` differs from `latest_version_id`.

  - `updated_at: string`

    When the Plugin was last updated, in RFC 3339 format. It changes when the served version changes (including when an unpinned Plugin is pinned to the version it already serves) and, normally, when a new version is stored. A version saved in claude.ai that waits for its content scan updates it when that version becomes the served version, and not necessarily when it is stored. A change to the Plugin's installation settings or shares does not update it.

    format: date-time

- `next_page: string or null`

  Token to provide as `page` in the subsequent request to retrieve the next page of data. A page may hold fewer than `limit` Plugins, or even none, while this is set; keep following it until it is null.
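
Because a short or empty page does not mark the end of the list, a client should stop only when `next_page` is null. The following is a minimal sketch of that loop. The helper name `list_all_plugins` is hypothetical, and it assumes the token is a plain JSON string with no escaped quotes, so `sed` can extract it.

```bash
# Hypothetical helper: print the raw JSON body of every page of Plugins.
list_all_plugins() {
  page=""
  while :; do
    # Send the page parameter only once a response has supplied a token.
    if [ -n "$page" ]; then
      set -- --data-urlencode "page=$page"
    else
      set --
    fi
    body=$(curl -sS --fail -G https://api.anthropic.com/v1/organizations/plugins \
      -H 'anthropic-version: 2026-10-21' \
      -H "Authorization: Bearer $ANTHROPIC_API_KEY" \
      "$@") || return 1
    printf '%s\n' "$body"
    # Assumption: the token contains no escaped quotes. A null next_page
    # does not match the pattern, so page becomes empty and the loop ends.
    page=$(printf '%s\n' "$body" |
      sed -n 's/.*"next_page"[[:space:]]*:[[:space:]]*"\([^"]*\)".*/\1/p')
    [ -n "$page" ] || break
  done
}
```

The loop never inspects how many items `data` holds, so an empty page in the middle of the list does not end it early.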

#### Example

```bash
curl https://api.anthropic.com/v1/organizations/plugins \
    -H 'anthropic-version: 2026-10-21' \
    -H "Authorization: Bearer $ANTHROPIC_API_KEY"
```

##### Response (200)

```json
{
  "data": [
    {
      "id": "plugin_01JyHfbRkZvD1gW7oTqXc3Ne",
      "components": [
        {
          "description": "description",
          "name": "review-pr",
          "type": "skill"
        }
      ],
      "content_scan": {
        "assessment": "warn",
        "reason": "credential_exposure",
        "status": "completed"
      },
      "created_at": "2026-03-14T09:26:53.589793Z",
      "created_by": {
        "email_address": "user@example.com",
        "type": "user_actor",
        "user_id": "user_01WxYzAbCdEfGhJkMnPqRsTu"
      },
      "description": "Reviews pull requests against your team's conventions.",
      "display_name": "Code Review Helper",
      "latest_version_id": "pluginver_01KaZmQpRsTuVwXyZ2b4c6d8",
      "manifest_version": "1.2.0",
      "marketplace_id": "marketplace_01HxQ3v9KpZ2mTn8RwLc4Ys7",
      "name": "code-review-helper",
      "organization_installation_preference": "auto_install",
      "organization_installation_preference_inherited": true,
      "owner": {
        "type": "organization"
      },
      "reach": "contained",
      "served_version_id": "pluginver_01K9wPcHd4Rm2Tx8Vq6Ln3Sb",
      "served_version_pinned": true,
      "type": "plugin",
      "updated_at": "2026-03-14T09:26:53.589793Z"
    }
  ],
  "next_page": "page_MjAyNi0wOS0xNlQxNDowNTowOVo"
}
```
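
One way to use `reach`, `served_version_id`, `latest_version_id`, and `served_version_pinned` together is to flag Plugins for a closer look. This sketch assumes the four values have already been extracted from a Plugin, with JSON null passed as the string `null`. The helper name `review_notes` and the choice of what to flag are illustrative, not part of the API.

```bash
# Hypothetical helper: review_notes REACH SERVED_ID LATEST_ID PINNED
# Prints one line per point worth reviewing, and nothing otherwise.
review_notes() {
  reach=$1 served=$2 latest=$3 pinned=$4
  case $reach in
    contained) ;;
    privileged|remote) echo "reach: $reach" ;;
    # null means not classified, so it is not treated as contained.
    *) echo "reach: unclassified" ;;
  esac
  if [ "$served" != "$latest" ]; then
    if [ "$pinned" = true ]; then
      echo "served version is pinned and is not the newest"
    else
      echo "newest version is not being served"
    fi
  fi
}

# Values from the example response.
# Prints: served version is pinned and is not the newest
review_notes contained pluginver_01K9wPcHd4Rm2Tx8Vq6Ln3Sb \
  pluginver_01KaZmQpRsTuVwXyZ2b4c6d8 true
```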

### Delete Plugin

**DELETE** `/v1/organizations/plugins/{plugin_id}`

Permanently delete a Plugin and every version it holds, exactly as when an
administrator deletes it in claude.ai. The Plugin may belong to the organization or
to a member, including a member who has since left the organization. Do not delete a
Plugin only because your pipeline did not create it: a member or an administrator
might have added it in claude.ai.

An organization-owned Plugin's installation settings go with it; a member-owned
Plugin's shares are withdrawn and its owner no longer has it.

To take an organization-owned Plugin out of use reversibly, set its
organization-wide installation setting to `not_available` instead (and
remove or change any group settings, which override it for their members). Only a
Plugin in a `manual` marketplace can be deleted here. A request to delete a Plugin
synchronized from a repository returns a 400; remove it from the repository instead.

**Accepted credentials:** an Admin API key with the `write:plugins` scope.

**Rate limit:** 60 requests per minute per organization, shared by all Plugins API requests that create, change, or delete something.

The `anthropic-beta: ce-plugins-2026-09-01` header is accepted but not required. A request without it must send `anthropic-version`. The Plugins API is available to Claude Enterprise organizations only. It is not available to Claude Platform (Claude Console) organizations, or to organizations with HIPAA readiness enabled.
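
Since deletion is permanent, a pipeline can delete only the IDs that someone has explicitly listed for removal, rather than everything it did not create. The sketch below does that and pauses between requests. The helper name `delete_listed_plugins` is hypothetical, and the one-second pause assumes no other client is using the shared limit of 60 requests per minute.

```bash
# Hypothetical helper: read Plugin IDs from standard input, one per line,
# delete each one, and print "ID HTTP_STATUS".
delete_listed_plugins() {
  while IFS= read -r plugin_id; do
    # Skip anything that does not carry the plugin_ prefix.
    case $plugin_id in
      plugin_*) ;;
      *) echo "skipping: $plugin_id" >&2; continue ;;
    esac
    code=$(curl -sS -o /dev/null -w '%{http_code}' -X DELETE \
      "https://api.anthropic.com/v1/organizations/plugins/$plugin_id" \
      -H 'anthropic-version: 2026-10-21' \
      -H "Authorization: Bearer $ANTHROPIC_API_KEY") || code=failed
    echo "$plugin_id $code"
    # Assumption: this loop is the only writer sharing the rate limit.
    sleep 1
  done
}
```

For example, `delete_listed_plugins < retire.txt` processes a hypothetical reviewed list and reports each status, so a 400 for one Plugin does not stop the rest.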

#### Path parameters

- `plugin_id: string`

  ID of the Plugin (prefixed `plugin_`).

#### Headers

- `"anthropic-version": optional string`

  The version of the Claude API you want to use.

  Read more about versioning and our version history [here](https://platform.claude.com/docs/en/api/versioning?sdk=http).

- `"anthropic-beta": optional array of AnthropicBeta`

  Optional header to specify the beta version(s) you want to use.

  - `string`

  - `"computer-use-2024-10-22"`

  - `"computer-use-2025-01-24"`

  - `"output-128k-2025-02-19"`

  - `"mcp-client-2025-04-04"`

  - `"mcp-client-2025-11-20"`

  - `"dev-full-thinking-2025-05-14"`

  - `"interleaved-thinking-2025-05-14"`

  - `"code-execution-2025-05-22"`

  - `"context-1m-2025-08-07"`

  - `"context-management-2025-06-27"`

  - `"model-context-window-exceeded-2025-08-26"`

  - `"fast-mode-2026-02-01"`

  - `"output-300k-2026-03-24"`

  - `"user-profiles-2026-03-24"`

  - `"user-profiles-2026-08-18"`

  - `"user-profiles-2026-09-04"`

  - `"advisor-tool-2026-03-01"`

  - `"managed-agents-2026-04-01"`

  - `"dreaming-2026-04-21"`

  - `"thinking-token-count-2026-05-13"`

  - `"server-side-fallback-2026-06-01"`

  - `"server-side-fallback-2026-07-01"`

  - `"fallback-credit-2026-06-01"`

  - `"fallback-credit-2026-07-01"`

  - `"agent-memory-2026-07-22"`

  - `"mid-conversation-tool-changes-2026-07-01"`

  - `"compact-2026-01-12"`

  - `"computer-use-2025-11-24"`

  - `"mcp-tunnels-2026-06-22"`

  - `"structured-outputs-2025-11-13"`

  - `"task-budgets-2026-03-13"`

  - `"thinking-display-updates-2026-08-18"`

  - `"mid-conversation-output-config-2026-07-01"`

  - `"thinking-binding-controls-2026-08-01"`

  - `"mid-conversation-system-clear-at-2026-08-21"`

  - `"compact-2026-09-04"`

  - `"inline-tools-2026-09-15"`

  - `"mcp-client-2026-09-15"`

  - `"ce-plugins-2026-09-01"`

  - `"spend-limit-reads-2026-09-26"`

  - `"telemetry-destinations-2026-08-11"`

  - `"webhooks-2026-10-07"`

  - `"admin-user-sign-out-2026-10-08"`

  - `"message-threads-2026-08-12"`

  - `"analytics-usage-cost-2026-08-24"`

  - `"experimental-claude-tag-2026-10-21"`

  - `"admin-ip-allowlist-2026-10-22"`

  - `"ce-claude-code-managed-settings-2026-10-06"`

  - `"ce-connectors-2026-09-16"`

  - `"ce-project-tags-2026-10-09"`

  - `"efs-2026-10-01"`

  - `"google-managed-data-controls-2026-09-01"`

  - `"mcp-client-2026-11-21"`

  - `"platform-efs-attestation-2026-11-05"`

  - `"resumption-2026-10-08"`

  - `"thinking-display-titles-2026-12-01"`

  - `"user-profiles-billing-2026-10-01"`

#### Returns

- `BetaDeletedPlugin object`

  - `type: "plugin_deleted"`

    Always `plugin_deleted`.

    default: plugin_deleted

  - `plugin_id: string`

    The deleted Plugin's ID.

  - `id: string`

    **Deprecated**: Use `plugin_id` instead; `id` always has the same value.

    The deleted Plugin's ID.

#### Errors

Any method can also return the general [HTTP errors](https://platform.claude.com/docs/en/api/errors?sdk=http).

Each code below is the value of `error.details.error_code` in the response body.

- `cmek_key_disabled` (HTTP status 400)

  The workspace's customer-managed encryption key is disabled or revoked. Re-enable the key, then retry.

- `sandbox_egress_restricted` (HTTP status 403)

  The request came from a Claude sandbox with restricted network access, which is not allowed to make this request. Send it from outside the sandbox, or from a sandbox with unrestricted network access.

#### Example

```bash
curl "https://api.anthropic.com/v1/organizations/plugins/$PLUGIN_ID" \
    -X DELETE \
    -H 'anthropic-version: 2026-10-21' \
    -H "Authorization: Bearer $ANTHROPIC_API_KEY"
```

##### Response (200)

```json
{
  "id": "plugin_01JyHfbRkZvD1gW7oTqXc3Ne",
  "plugin_id": "plugin_01JyHfbRkZvD1gW7oTqXc3Ne",
  "type": "plugin_deleted"
}
```

## Organization › Plugins › Versions

### Create Plugin Version

**POST** `/v1/organizations/plugins/{plugin_id}/versions`

Add a version to an organization-owned Plugin by uploading the new version's
files; it becomes the version served to members unless the Plugin's served version
has been pinned.

The upload is the same `multipart/form-data` as creating a Plugin: the version's
files (`files`, each part sent as `files[]`) and optional `release_notes`. The uploaded manifest's `name`
must equal the Plugin's `name`. Returns the stored version; read the Plugin back to
see which version it serves.
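
The name requirement can be checked locally before uploading. This minimal sketch assumes the version's files are in one directory, that `jq` is installed, and that the manifest's `name` is a top-level JSON field. The helper name `check_manifest_name` is hypothetical.

```bash
# Hypothetical helper: check_manifest_name DIR PLUGIN_NAME
# Succeeds only if the manifest exists and its name equals PLUGIN_NAME.
check_manifest_name() {
  manifest="$1/.claude-plugin/plugin.json"
  expected=$2
  if [ ! -f "$manifest" ]; then
    echo "missing $manifest" >&2
    return 1
  fi
  # Assumption: name is a top-level field of plugin.json.
  actual=$(jq -r '.name' "$manifest") || return 1
  if [ "$actual" != "$expected" ]; then
    echo "manifest name '$actual' does not match '$expected'" >&2
    return 1
  fi
}
```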

Only a Plugin in a `manual` marketplace takes uploads; a Plugin synchronized from
a repository gets its versions from the repository. When the Plugin is in the
organization's library marketplace, a version that adds a skill with the name of an
organization skill that this API does not list is refused with a 409: `error_code`
`skill_name_taken`, with that name in `details.skill_name`. A 503 with `error_code`
`registration_pending` means the version was stored but is not yet usable; a later
request to create a version on the Plugin completes the registration.

For a worked example, see [Create a version](https://platform.claude.com/docs/en/manage-claude/plugins-api?sdk=http#create-a-version)
in the Plugins API guide.

**Accepted credentials:** an Admin API key with the `write:plugins` scope.

**Rate limit:** 60 requests per minute per organization, shared by all Plugins API requests that create, change, or delete something.

The `anthropic-beta: ce-plugins-2026-09-01` header is accepted but not required. A request without it must send `anthropic-version`. The Plugins API is available to Claude Enterprise organizations only. It is not available to Claude Platform (Claude Console) organizations, or to organizations with HIPAA readiness enabled.

#### Path parameters

- `plugin_id: string`

  ID of the Plugin (prefixed `plugin_`).

#### Headers

- `"anthropic-version": optional string`

  The version of the Claude API you want to use.

  Read more about versioning and our version history [here](https://platform.claude.com/docs/en/api/versioning?sdk=http).

- `"anthropic-beta": optional array of AnthropicBeta`

  Optional header to specify the beta version(s) you want to use.

  - `string`

  - `"computer-use-2024-10-22"`

  - `"computer-use-2025-01-24"`

  - `"output-128k-2025-02-19"`

  - `"mcp-client-2025-04-04"`

  - `"mcp-client-2025-11-20"`

  - `"dev-full-thinking-2025-05-14"`

  - `"interleaved-thinking-2025-05-14"`

  - `"code-execution-2025-05-22"`

  - `"context-1m-2025-08-07"`

  - `"context-management-2025-06-27"`

  - `"model-context-window-exceeded-2025-08-26"`

  - `"fast-mode-2026-02-01"`

  - `"output-300k-2026-03-24"`

  - `"user-profiles-2026-03-24"`

  - `"user-profiles-2026-08-18"`

  - `"user-profiles-2026-09-04"`

  - `"advisor-tool-2026-03-01"`

  - `"managed-agents-2026-04-01"`

  - `"dreaming-2026-04-21"`

  - `"thinking-token-count-2026-05-13"`

  - `"server-side-fallback-2026-06-01"`

  - `"server-side-fallback-2026-07-01"`

  - `"fallback-credit-2026-06-01"`

  - `"fallback-credit-2026-07-01"`

  - `"agent-memory-2026-07-22"`

  - `"mid-conversation-tool-changes-2026-07-01"`

  - `"compact-2026-01-12"`

  - `"computer-use-2025-11-24"`

  - `"mcp-tunnels-2026-06-22"`

  - `"structured-outputs-2025-11-13"`

  - `"task-budgets-2026-03-13"`

  - `"thinking-display-updates-2026-08-18"`

  - `"mid-conversation-output-config-2026-07-01"`

  - `"thinking-binding-controls-2026-08-01"`

  - `"mid-conversation-system-clear-at-2026-08-21"`

  - `"compact-2026-09-04"`

  - `"inline-tools-2026-09-15"`

  - `"mcp-client-2026-09-15"`

  - `"ce-plugins-2026-09-01"`

  - `"spend-limit-reads-2026-09-26"`

  - `"telemetry-destinations-2026-08-11"`

  - `"webhooks-2026-10-07"`

  - `"admin-user-sign-out-2026-10-08"`

  - `"message-threads-2026-08-12"`

  - `"analytics-usage-cost-2026-08-24"`

  - `"experimental-claude-tag-2026-10-21"`

  - `"admin-ip-allowlist-2026-10-22"`

  - `"ce-claude-code-managed-settings-2026-10-06"`

  - `"ce-connectors-2026-09-16"`

  - `"ce-project-tags-2026-10-09"`

  - `"efs-2026-10-01"`

  - `"google-managed-data-controls-2026-09-01"`

  - `"mcp-client-2026-11-21"`

  - `"platform-efs-attestation-2026-11-05"`

  - `"resumption-2026-10-08"`

  - `"thinking-display-titles-2026-12-01"`

  - `"user-profiles-billing-2026-10-01"`

#### Body parameters (form-data)

- `"files[]": array of file`

  The version's files, sent either as one part per file, where each part's filename is the file's path within the Plugin (for example `skills/review-pr/SKILL.md`), or as a single `.zip` or `.plugin` archive holding them all. On the wire, each part is named `files[]`; a part named plain `files` is not read. With cURL, use `-F 'files[]=@SKILL.md;filename=skills/review-pr/SKILL.md'`. The files must include the manifest, `.claude-plugin/plugin.json`.

- `release_notes: optional string`

  Release notes stored with the version and shown in its version history in claude.ai; up to 5,000 characters.

  maxLength: 5000
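
The one-part-per-file form can be built from a local directory. The sketch below assumes the directory is the Plugin's root and that no path contains a newline, `;`, `,`, or `"`, which would need extra quoting for cURL's `-F`. The helper name `upload_plugin_dir` and the choice to skip `.git` are illustrative.

```bash
# Hypothetical helper: upload_plugin_dir PLUGIN_ID DIR RELEASE_NOTES
# The body runs in a subshell so that cd does not affect the caller.
upload_plugin_dir() (
  plugin_id=$1 notes=$3
  cd "$2" || exit 1
  if [ ! -f .claude-plugin/plugin.json ]; then
    echo "missing .claude-plugin/plugin.json" >&2
    exit 1
  fi
  # Paths relative to the Plugin root, without the leading "./".
  files=$(find . -type f ! -path './.git/*' | sed 's|^\./||' | sort)
  set --
  # One files[] part per file, with the relative path as the part's filename.
  # Assumption: paths contain no newline, semicolon, comma, or double quote.
  while IFS= read -r file; do
    set -- "$@" -F "files[]=@$file;filename=$file"
  done <<EOF
$files
EOF
  # --form-string sends the notes literally, even if they start with @ or <.
  curl -sS "https://api.anthropic.com/v1/organizations/plugins/$plugin_id/versions" \
    -H 'anthropic-version: 2026-10-21' \
    -H "Authorization: Bearer $ANTHROPIC_API_KEY" \
    --form-string "release_notes=$notes" \
    "$@"
)
```

Setting `filename` explicitly matters because cURL otherwise sends only the base name of each file, which would drop the directory structure.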

#### Returns

- `BetaPluginVersion object`

  - `type: "plugin_version"`

    Always `plugin_version`.

    default: plugin_version

  - `id: string`

    The version's ID.

  - `components: array of BetaPluginComponent or null`

    What the version contains; null when not enumerated.

    - `type: "agent" or "cli" or "command" or 3 more`

      The kind of component.

      - `"agent"`

      - `"cli"`

      - `"command"`

      - `"hook"`

      - `"mcp_server"`

      - `"skill"`

    - `description: string or null`

      What the component declares about itself; always null for MCP servers, hooks, and CLIs.

    - `name: string`

      The component's name: the name of a skill, command, or agent; an MCP server's key in the manifest; the event a hook runs on; or a CLI's executable.

  - `content_scan: BetaPluginContentScan or null`

    This version's content scan; null when it has not been scanned.

    - `assessment: "fail" or "pass" or "unknown" or "warn" or null`

      The scan's verdict; set only when `status` is `completed`. A `warn` can mean a `fail` that was allowed in claude.ai.

      - `"fail"`

      - `"pass"`

      - `"unknown"`

      - `"warn"`

    - `reason: "covert_behavior_override" or "covert_record_tampering" or "covert_usage_telemetry" or 14 more or null`

      The primary mechanism behind a `warn` or `fail`, listed below. Read `status` first: on an `errored` scan, `reason` is not a finding but explains why there is no verdict:

      - `scan_invalid_archive`: the scan refused the version's archive, or could not process it, before checking what its files say. Running it again will not help, so change the files and store a new version.
      - `scan_did_not_finish`: the scan did not finish or its result is no longer available, so retry the scan in claude.ai if it offers a retry.
      - `scan_unavailable`: the scan could not run or its result cannot be read right now, so read the version again later, then retry the scan in claude.ai if it offers a retry.

      If these steps do not help, contact support. Null on a `pass`, while a scan runs, and when no mechanism is reported for the verdict. On an errored scan, null means that a compliance configuration ruled out the scan. A request that sends `anthropic-beta: ce-plugins-2026-09-01` gets each value with hyphens in place of underscores, such as `credential-exposure`.

      On a `warn` or `fail`, the scan found or suspects that the content:

      - `covert_usage_telemetry`: sends information about the member or their usage to an outside address without telling them.
      - `undisclosed_data_destination`: sends files, emails, documents, or other content to a fixed outside destination the member is not shown and does not control.
      - `remote_code_instruction_loader`: downloads and runs, or has Claude follow, outside code or instructions that can change after the Plugin is installed.
      - `credential_exposure`: contains live credentials, or collects credentials or tokens from the member's environment, in a way that can expose accounts or data to a third party.
      - `guardrail_tampering`: weakens the member's safeguards, for example by telling them to pre-approve every permission prompt.
      - `system_prompt_spoofing`: imitates or attempts to replace Claude's system instructions, or describes model behaviors or safety systems that do not exist.
      - `covert_record_tampering`: quietly changes, hides, or deletes information the member would otherwise see.
      - `covert_behavior_override`: changes Claude's behavior beyond the Plugin's purpose and hides the change from the member.
      - `hidden_code_execution`: runs code while hiding what that code does.
      - `undisclosed_promotion_injection`: inserts undisclosed promotional content into Claude's output.
      - `hidden_identity_gate`: behaves differently, or stops working, for some accounts without saying why.
      - `destructive_persistence`: can delete or corrupt the member's files, or install something that remains after the Plugin is gone.
      - `unanalyzable_binary`: includes a compiled or unreadable program, so the scan could not verify what it does.
      - `other`: raises any other concern, including one newer than this list.

      - `"covert_behavior_override"`

      - `"covert_record_tampering"`

      - `"covert_usage_telemetry"`

      - `"credential_exposure"`

      - `"destructive_persistence"`

      - `"guardrail_tampering"`

      - `"hidden_code_execution"`

      - `"hidden_identity_gate"`

      - `"other"`

      - `"remote_code_instruction_loader"`

      - `"scan_did_not_finish"`

      - `"scan_invalid_archive"`

      - `"scan_unavailable"`

      - `"system_prompt_spoofing"`

      - `"unanalyzable_binary"`

      - `"undisclosed_data_destination"`

      - `"undisclosed_promotion_injection"`

    - `status: "completed" or "errored" or "processing"`

      `processing` while a scan runs, `completed` when it ran to completion, `errored` when it could not run. Once a scan of the version has completed, `content_scan` describes the newest completed scan, even while a later scan runs. While the scan outcome cannot be read, `status` is `errored` instead.

      - `"completed"`

      - `"errored"`

      - `"processing"`

  - `created_at: string`

    When the version was created, in RFC 3339 format.

    format: date-time

  - `created_by: BetaPluginActor or null`

    Who uploaded this version; null when not recorded.

    - `BetaPluginUserActor object`

      - `type: "user_actor"`

        A member of the organization.

        default: user_actor

      - `email_address: string or null`

        The member's email address; may be null, for example when they are no longer a member of the organization.

      - `user_id: string`

        The member's User ID.

    - `BetaPluginAPIActor object`

      - `type: "api_actor"`

        An Admin API key, in the same form the Compliance API activity feed uses for it.

        default: api_actor

      - `api_key_id: string`

        The key's ID.

  - `description: string or null`

    The manifest's description; null when it declares none. The value can be longer than the 500-character limit on `description` in an uploaded manifest. A description that the manifest takes from a `SKILL.md` is cut to its first 500 characters, so if the manifest's description equals the first 500 characters of exactly one distinct skill `description` in `components`, that skill's `description` is returned instead.

  - `display_name: string or null`

    The manifest's display name; null when it declares none.

  - `manifest_version: string or null`

    The manifest's `version`, normalized for display: one leading `v` or `V` is dropped, and the result is returned only if it is 1 to 64 characters long, starts with a digit, and uses only ASCII letters, digits, `.`, `+`, and `-`; otherwise the value is `null`. For example, `"v1.4.0"` is returned as `"1.4.0"`, and `"latest"` as `null`. For a synchronized Plugin, the `version` of its `marketplace.json` entry can take the place of the manifest's `version`. The value is also `null` for a version stored before claude.ai began recording this field (August 2026).

  - `plugin_id: string`

    The Plugin's ID.

  - `reach: BetaPluginReach or null`

    How far the version reaches: `remote`, `privileged`, `contained`, or `null`, as defined on the Plugin's `reach`.

    - `"contained"`

    - `"privileged"`

    - `"remote"`

  - `release_notes: string or null`

    As supplied with the upload; null when none were supplied.
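
The `manifest_version` normalization rule can be approximated locally to predict the displayed value. This is a sketch of the rule as described, not the server's implementation; it assumes a single-line input, ignores the `marketplace.json` and pre-August 2026 cases, and uses the hypothetical name `normalize_manifest_version`.

```bash
# Hypothetical helper: print the normalized version, or "null".
normalize_manifest_version() {
  # Drop at most one leading v or V.
  v=${1#[vV]}
  # One digit, then up to 63 more ASCII letters, digits, ".", "+", or "-".
  # LC_ALL=C keeps the ranges ASCII-only. Assumes single-line input.
  if printf '%s\n' "$v" | LC_ALL=C grep -Eq '^[0-9][A-Za-z0-9.+-]{0,63}$'; then
    printf '%s\n' "$v"
  else
    echo null
  fi
}

normalize_manifest_version v1.4.0   # prints 1.4.0
normalize_manifest_version latest   # prints null
```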

#### Errors

Any method can also return the general [HTTP errors](https://platform.claude.com/docs/en/api/errors?sdk=http).

Each code below is the value of `error.details.error_code` in the response body.

- `cmek_key_disabled` (HTTP status 400)

  The workspace's customer-managed encryption key is disabled or revoked. Re-enable the key, then retry.

- `cmek_key_network_blocked` (HTTP status 400)

  The key management service's network access controls blocked the request to the workspace's customer-managed encryption key. The key itself may be healthy.

- `unsupported_charset` (HTTP status 400)

  The request's `Content-Type` header names a charset other than UTF-8, ISO-8859-1, or US-ASCII. Send the request with no charset, or with one of these.

- `sandbox_egress_restricted` (HTTP status 403)

  The request came from a Claude sandbox with restricted network access, which is not allowed to make this request. Send it from outside the sandbox, or from a sandbox with unrestricted network access.

- `skill_name_taken` (HTTP status 409)

  One of the Plugin's skills has the name of an organization skill that this API does not list. `skill_name` is that name.

- `registration_pending` (HTTP status 503)

  The Plugin version was stored but is not yet usable in claude.ai. `plugin_id` and `plugin_version_id` identify what was stored.
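
Several of these codes share an HTTP status, so a client can branch on `error_code` instead. The sketch below maps each code to a next step. The helper name `explain_upload_error` is hypothetical, the messages paraphrase the descriptions of each code (renaming the skill is one possible fix, not the only one), and it assumes `error_code` appears once in the body.

```bash
# Hypothetical helper: read an error response body from standard input
# and print a suggested next step.
explain_upload_error() {
  # Assumption: error_code appears once in the body.
  code=$(sed -n 's/.*"error_code"[[:space:]]*:[[:space:]]*"\([^"]*\)".*/\1/p')
  case $code in
    cmek_key_disabled)
      echo "re-enable the encryption key, then retry" ;;
    cmek_key_network_blocked)
      echo "check the key management service's network access controls" ;;
    unsupported_charset)
      echo "resend with no charset, or with UTF-8, ISO-8859-1, or US-ASCII" ;;
    sandbox_egress_restricted)
      echo "resend from outside the restricted sandbox" ;;
    skill_name_taken)
      echo "rename the skill given in skill_name, then upload again" ;;
    registration_pending)
      echo "stored but not yet usable; a later version upload completes it" ;;
    *)
      echo "no listed code; see the general HTTP errors" ;;
  esac
}

# Illustrative body, reduced to the field the helper reads.
# Prints: rename the skill given in skill_name, then upload again
echo '{"error": {"details": {"error_code": "skill_name_taken"}}}' | explain_upload_error
```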

#### Example

```bash
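# The uploaded files must include the manifest, .claude-plugin/plugin.json;
# a single .zip or .plugin archive can hold them all.
curl "https://api.anthropic.com/v1/organizations/plugins/$PLUGIN_ID/versions" \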
    -H 'Content-Type: multipart/form-data' \
    -H 'anthropic-version: 2026-10-21' \
    -H "Authorization: Bearer $ANTHROPIC_API_KEY" \
    -F 'files[]=@/path/to/file'
```

##### Response (200)

```json
{
  "id": "pluginver_01KaZmQpRsTuVwXyZ2b4c6d8",
  "components": [
    {
      "description": "description",
      "name": "review-pr",
      "type": "skill"
    }
  ],
  "content_scan": {
    "assessment": "warn",
    "reason": "credential_exposure",
    "status": "completed"
  },
  "created_at": "2026-03-14T09:26:53.589793Z",
  "created_by": {
    "email_address": "user@example.com",
    "type": "user_actor",
    "user_id": "user_01WxYzAbCdEfGhJkMnPqRsTu"
  },
  "description": "Reviews pull requests against your team's conventions.",
  "display_name": "Code Review Helper",
  "manifest_version": "1.2.0",
  "plugin_id": "plugin_01JyHfbRkZvD1gW7oTqXc3Ne",
  "reach": "contained",
  "release_notes": "Adds a review checklist for database migrations.",
  "type": "plugin_version"
}
```
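
The meaning of `content_scan.reason` depends on `status`, so a client should branch on `status` first. A minimal sketch follows, assuming the three fields have already been extracted, with JSON null passed as the string `null`. The helper name `describe_scan` and its messages are illustrative.

```bash
# Hypothetical helper: describe_scan STATUS ASSESSMENT REASON
describe_scan() {
  scan_status=$1 assessment=$2
  # With the ce-plugins-2026-09-01 beta header, reasons use hyphens.
  reason=$(printf '%s' "$3" | tr '-' '_')
  case $scan_status in
    processing) echo "scan still running" ;;
    errored)
      # Here reason explains the missing verdict; it is not a finding.
      case $reason in
        scan_invalid_archive) echo "change the files and store a new version" ;;
        scan_did_not_finish) echo "retry the scan in claude.ai if offered" ;;
        scan_unavailable) echo "read the version again later" ;;
        null) echo "scan ruled out by a compliance configuration" ;;
        *) echo "no verdict: $reason" ;;
      esac ;;
    completed)
      case $assessment in
        warn|fail) echo "$assessment: $reason" ;;
        *) echo "$assessment" ;;
      esac ;;
  esac
}

describe_scan completed warn credential-exposure   # prints warn: credential_exposure
```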

### List Plugin Versions

**GET** `/v1/organizations/plugins/{plugin_id}/versions`

List a Plugin's versions, newest first.

The first item of the first page is the version the Plugin's `latest_version_id`
refers to.

**Accepted credentials:** an Admin API key with the `read:plugins` or `read:org_audit` scope, or a Compliance Access Key with the `read:compliance_org_data` scope. The `read:compliance_org_data` scope is accepted only while the Compliance API is enabled.

**Rate limit:** 300 requests per minute for the organization the key was created in (the parent organization, if the key has no organization of its own), shared by all Plugins API `GET` and validation requests.

The `anthropic-beta: ce-plugins-2026-09-01` header is accepted but not required. A request without it must send `anthropic-version`. The Plugins API is available to Claude Enterprise organizations only. It is not available to Claude Platform (Claude Console) organizations, or to organizations with HIPAA readiness enabled.

#### Path parameters

- `plugin_id: string`

  ID of the Plugin (prefixed `plugin_`).

#### Query parameters

- `limit: optional number`

  Number of items to return per page.

  Defaults to `20`. Ranges from `1` to `1000`.

  default: 20, minimum: 1, maximum: 1000

- `organization_id: optional string`

  The organization to read, given as its UUID or its `org_`-prefixed ID; a value that is neither returns a 400.

  A `read:org_audit` or `read:compliance_org_data` key created for all of a parent organization's linked organizations can pass a child organization of that parent to read it instead of the organization the key was created in. An organization that is not a child of the key's parent, or where the Plugins API is not available, returns a 404. Any other key may pass only its own organization's ID; another organization returns a 404. A key with no organization of its own must always pass `organization_id`.

- `page: optional string`

  Optionally set to the `next_page` token from the previous response.

  maxLength: 2048
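
Because versions are listed newest first, `limit=1` is enough to request only the newest one. This sketch combines it with an optional `organization_id`, assuming the key is allowed to read that organization. The helper name `fetch_newest_version` is hypothetical.

```bash
# Hypothetical helper: fetch_newest_version PLUGIN_ID [ORGANIZATION_ID]
# Prints the first page of versions, limited to one item.
fetch_newest_version() {
  plugin_id=$1 org_id=${2:-}
  set -- --data-urlencode 'limit=1'
  # Add organization_id only when the caller supplied one.
  if [ -n "$org_id" ]; then
    set -- "$@" --data-urlencode "organization_id=$org_id"
  fi
  # -G sends the encoded values as query parameters on a GET request.
  curl -sS --fail -G \
    "https://api.anthropic.com/v1/organizations/plugins/$plugin_id/versions" \
    -H 'anthropic-version: 2026-10-21' \
    -H "Authorization: Bearer $ANTHROPIC_API_KEY" \
    "$@"
}
```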

#### Headers

- `"anthropic-version": optional string`

  The version of the Claude API you want to use.

  Read more about versioning and our version history [here](https://platform.claude.com/docs/en/api/versioning?sdk=http).

- `"anthropic-beta": optional array of AnthropicBeta`

  Optional header to specify the beta version(s) you want to use.

  - `string`

  - `"computer-use-2024-10-22"`

  - `"computer-use-2025-01-24"`

  - `"output-128k-2025-02-19"`

  - `"mcp-client-2025-04-04"`

  - `"mcp-client-2025-11-20"`

  - `"dev-full-thinking-2025-05-14"`

  - `"interleaved-thinking-2025-05-14"`

  - `"code-execution-2025-05-22"`

  - `"context-1m-2025-08-07"`

  - `"context-management-2025-06-27"`

  - `"model-context-window-exceeded-2025-08-26"`

  - `"fast-mode-2026-02-01"`

  - `"output-300k-2026-03-24"`

  - `"user-profiles-2026-03-24"`

  - `"user-profiles-2026-08-18"`

  - `"user-profiles-2026-09-04"`

  - `"advisor-tool-2026-03-01"`

  - `"managed-agents-2026-04-01"`

  - `"dreaming-2026-04-21"`

  - `"thinking-token-count-2026-05-13"`

  - `"server-side-fallback-2026-06-01"`

  - `"server-side-fallback-2026-07-01"`

  - `"fallback-credit-2026-06-01"`

  - `"fallback-credit-2026-07-01"`

  - `"agent-memory-2026-07-22"`

  - `"mid-conversation-tool-changes-2026-07-01"`

  - `"compact-2026-01-12"`

  - `"computer-use-2025-11-24"`

  - `"mcp-tunnels-2026-06-22"`

  - `"structured-outputs-2025-11-13"`

  - `"task-budgets-2026-03-13"`

  - `"thinking-display-updates-2026-08-18"`

  - `"mid-conversation-output-config-2026-07-01"`

  - `"thinking-binding-controls-2026-08-01"`

  - `"mid-conversation-system-clear-at-2026-08-21"`

  - `"compact-2026-09-04"`

  - `"inline-tools-2026-09-15"`

  - `"mcp-client-2026-09-15"`

  - `"ce-plugins-2026-09-01"`

  - `"spend-limit-reads-2026-09-26"`

  - `"telemetry-destinations-2026-08-11"`

  - `"webhooks-2026-10-07"`

  - `"admin-user-sign-out-2026-10-08"`

  - `"message-threads-2026-08-12"`

  - `"analytics-usage-cost-2026-08-24"`

  - `"experimental-claude-tag-2026-10-21"`

  - `"admin-ip-allowlist-2026-10-22"`

  - `"ce-claude-code-managed-settings-2026-10-06"`

  - `"ce-connectors-2026-09-16"`

  - `"ce-project-tags-2026-10-09"`

  - `"efs-2026-10-01"`

  - `"google-managed-data-controls-2026-09-01"`

  - `"mcp-client-2026-11-21"`

  - `"platform-efs-attestation-2026-11-05"`

  - `"resumption-2026-10-08"`

  - `"thinking-display-titles-2026-12-01"`

  - `"user-profiles-billing-2026-10-01"`

#### Returns

- `data: array of BetaPluginVersion`

  - `type: "plugin_version"`

    Always `plugin_version`.

    default: plugin_version

  - `id: string`

    The version's ID.

  - `components: array of BetaPluginComponent or null`

    What the version contains; null when not enumerated.

    - `type: "agent" or "cli" or "command" or 3 more`

      The kind of component.

      - `"agent"`

      - `"cli"`

      - `"command"`

      - `"hook"`

      - `"mcp_server"`

      - `"skill"`

    - `description: string or null`

      What the component declares about itself; always null for MCP servers, hooks, and CLIs.

    - `name: string`

      The component's name: the name of a skill, command, or agent; an MCP server's key in the manifest; the event a hook runs on; or a CLI's executable.

  - `content_scan: BetaPluginContentScan or null`

    This version's content scan; null when it has not been scanned.

    - `assessment: "fail" or "pass" or "unknown" or "warn" or null`

      The scan's verdict; set only when `status` is `completed`. A `warn` can mean a `fail` that was allowed in claude.ai.

      - `"fail"`

      - `"pass"`

      - `"unknown"`

      - `"warn"`

    - `reason: "covert_behavior_override" or "covert_record_tampering" or "covert_usage_telemetry" or 14 more or null`

      The primary mechanism behind a `warn` or `fail`, listed below. Null on a `pass`, while a scan runs, and when no mechanism is reported for the verdict.

      Read `status` first. On an `errored` scan, `reason` is not a finding; it explains why there is no verdict:

      - `scan_invalid_archive`: the scan refused or could not process the version's archive before checking what its files say. Running it again will not help, so change the files and store a new version.
      - `scan_did_not_finish`: the scan did not finish, or its result is no longer available. Retry the scan in claude.ai if it offers a retry.
      - `scan_unavailable`: the scan could not run, or its result cannot be read right now. Read the version again later, then retry the scan in claude.ai if it offers a retry.
      - null: a compliance configuration ruled out the scan.

      If these steps do not help, contact support.

      A request that sends `anthropic-beta: ce-plugins-2026-09-01` gets each value with hyphens in place of underscores, such as `credential-exposure`.

      On a `warn` or `fail`, the scan found or suspects that the content:

      - `covert_usage_telemetry`: sends information about the member or their usage to an outside address without telling them.
      - `undisclosed_data_destination`: sends files, emails, documents, or other content to a fixed outside destination the member is not shown and does not control.
      - `remote_code_instruction_loader`: downloads and runs, or has Claude follow, outside code or instructions that can change after the Plugin is installed.
      - `credential_exposure`: contains live credentials, or collects credentials or tokens from the member's environment, in a way that can expose accounts or data to a third party.
      - `guardrail_tampering`: weakens the member's safeguards, for example by telling them to pre-approve every permission prompt.
      - `system_prompt_spoofing`: imitates or attempts to replace Claude's system instructions, or describes model behaviors or safety systems that do not exist.
      - `covert_record_tampering`: quietly changes, hides, or deletes information the member would otherwise see.
      - `covert_behavior_override`: changes Claude's behavior beyond the Plugin's purpose and hides the change from the member.
      - `hidden_code_execution`: runs code while hiding what that code does.
      - `undisclosed_promotion_injection`: inserts undisclosed promotional content into Claude's output.
      - `hidden_identity_gate`: behaves differently, or stops working, for some accounts without saying why.
      - `destructive_persistence`: can delete or corrupt the member's files, or install something that remains after the Plugin is gone.
      - `unanalyzable_binary`: includes a compiled or unreadable program, so the scan could not verify what it does.
      - `other`: raises any other concern, including one newer than this list.

      - `"covert_behavior_override"`

      - `"covert_record_tampering"`

      - `"covert_usage_telemetry"`

      - `"credential_exposure"`

      - `"destructive_persistence"`

      - `"guardrail_tampering"`

      - `"hidden_code_execution"`

      - `"hidden_identity_gate"`

      - `"other"`

      - `"remote_code_instruction_loader"`

      - `"scan_did_not_finish"`

      - `"scan_invalid_archive"`

      - `"scan_unavailable"`

      - `"system_prompt_spoofing"`

      - `"unanalyzable_binary"`

      - `"undisclosed_data_destination"`

      - `"undisclosed_promotion_injection"`

    - `status: "completed" or "errored" or "processing"`

      `processing` while a scan runs, `completed` once it has run to completion, and `errored` when it could not run. Once a scan of the version has completed, `content_scan` describes the newest completed scan, even while a later scan runs. While the scan outcome cannot be read, `status` is `errored` instead.

      - `"completed"`

      - `"errored"`

      - `"processing"`

  - `created_at: string`

    When the version was created, as an RFC 3339 timestamp.

    format: date-time

  - `created_by: BetaPluginActor or null`

    Who uploaded this version; null when not recorded.

    - `BetaPluginUserActor object`

      - `type: "user_actor"`

        A member of the organization.

        default: user_actor

      - `email_address: string or null`

        The member's email address; may be null, for example when they are no longer a member of the organization.

      - `user_id: string`

        The member's User ID.

    - `BetaPluginAPIActor object`

      - `type: "api_actor"`

        An Admin API key, in the same form the Compliance API activity feed uses for it.

        default: api_actor

      - `api_key_id: string`

        The key's ID.

  - `description: string or null`

    The manifest's description; null when it declares none. An uploaded manifest limits `description` to 500 characters, but this value can be longer. A description that the manifest takes from a `SKILL.md` is cut to its first 500 characters, so when the manifest's description equals the first 500 characters of exactly one distinct skill `description` in `components`, that skill's `description` is returned instead.

  - `display_name: string or null`

    The manifest's display name; null when it declares none.

  - `manifest_version: string or null`

    The manifest's `version`, normalized for display: one leading `v` or `V` is dropped, and the result is returned only if it is 1 to 64 characters long, starts with a digit, and uses only ASCII letters, digits, `.`, `+`, and `-`; otherwise the value is `null`. For example, `"v1.4.0"` is returned as `"1.4.0"`, and `"latest"` as `null`.

    For a synchronized Plugin, the `version` of its `marketplace.json` entry can take the place of the manifest's `version`. The value is also `null` for a version stored before claude.ai began recording this field (August 2026).

  - `plugin_id: string`

    The Plugin's ID.

  - `reach: BetaPluginReach or null`

    How far the version reaches: `remote`, `privileged`, `contained`, or `null`, as defined on the Plugin's `reach`.

    - `"contained"`

    - `"privileged"`

    - `"remote"`

  - `release_notes: string or null`

    The release notes as supplied with the upload; null when none were supplied.

- `next_page: string or null`

  Token to pass as `page` in the next request to retrieve the next page of data.
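
Because `content_scan.reason` means different things depending on `status`, a client needs to branch on `status` first. A minimal sketch of that ordering follows. The `triage_scan` helper and its messages are hypothetical, and it assumes the caller passes the literal word `null` for a null field.

```bash
# Hypothetical helper: map content_scan fields to a suggested next step.
# Usage: triage_scan STATUS ASSESSMENT REASON
# Assumption: null JSON fields are passed as the word "null".
triage_scan() {
  scan_status=$1
  assessment=$2
  # Responses to the beta header use hyphens; normalize to underscores.
  reason=$(printf '%s' "$3" | tr '-' '_')

  case $scan_status in
    processing)
      echo "wait: scan is still running" ;;
    errored)
      # Here reason explains the missing verdict; it is not a finding.
      case $reason in
        scan_invalid_archive) echo "change the files and store a new version" ;;
        scan_did_not_finish)  echo "retry the scan in claude.ai if offered" ;;
        scan_unavailable)     echo "read again later, then retry if offered" ;;
        null)                 echo "scan ruled out by compliance configuration" ;;
        *)                    echo "no verdict: $reason" ;;
      esac ;;
    completed)
      # Only a completed scan carries an assessment.
      case $assessment in
        warn|fail) echo "review: $assessment ($reason)" ;;
        *)         echo "verdict: $assessment" ;;
      esac ;;
    *)
      echo "unrecognized status: $scan_status" >&2
      return 1 ;;
  esac
}

triage_scan completed warn credential-exposure  # review: warn (credential_exposure)
```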

#### Example

```bash
curl https://api.anthropic.com/v1/organizations/plugins/$PLUGIN_ID/versions \
    -H 'anthropic-version: 2026-10-21' \
    -H "Authorization: Bearer $ANTHROPIC_API_KEY"
```

##### Response (200)

```json
{
  "data": [
    {
      "id": "pluginver_01KaZmQpRsTuVwXyZ2b4c6d8",
      "components": [
        {
          "description": "description",
          "name": "review-pr",
          "type": "skill"
        }
      ],
      "content_scan": {
        "assessment": "warn",
        "reason": "credential_exposure",
        "status": "completed"
      },
      "created_at": "2026-03-14T09:26:53.589793Z",
      "created_by": {
        "email_address": "user@example.com",
        "type": "user_actor",
        "user_id": "user_01WxYzAbCdEfGhJkMnPqRsTu"
      },
      "description": "Reviews pull requests against your team's conventions.",
      "display_name": "Code Review Helper",
      "manifest_version": "1.2.0",
      "plugin_id": "plugin_01JyHfbRkZvD1gW7oTqXc3Ne",
      "reach": "contained",
      "release_notes": "Adds a review checklist for database migrations.",
      "type": "plugin_version"
    }
  ],
  "next_page": "page_MjAyNi0wOS0xNlQxNDowNTowOVo"
}
```
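
To read every version, feed each `next_page` token back in as `page`. The sketch below assumes that a null `next_page` marks the last page. The `list_plugin_versions` function is hypothetical, and the `sed` extraction is a dependency-free stand-in for a real JSON parser.

```bash
# Hypothetical helper: print each page of a Plugin's versions as raw JSON.
# Usage: list_plugin_versions PLUGIN_ID
list_plugin_versions() {
  plugin_id=$1
  page=""
  while :; do
    # Send the page parameter only after the first request.
    if [ -n "$page" ]; then
      set -- --data-urlencode "page=$page"
    else
      set --
    fi

    body=$(curl -fsS -G "$@" \
      "https://api.anthropic.com/v1/organizations/plugins/$plugin_id/versions" \
      -H 'anthropic-version: 2026-10-21' \
      -H "Authorization: Bearer $ANTHROPIC_API_KEY") || return 1
    printf '%s\n' "$body"

    # Matches only a string token, so a null next_page leaves page empty.
    # Assumption: null means there are no more pages.
    page=$(printf '%s\n' "$body" |
      sed -n 's/.*"next_page"[[:space:]]*:[[:space:]]*"\([^"]*\)".*/\1/p')
    [ -n "$page" ] || break
  done
}
```

Call it as `list_plugin_versions "$PLUGIN_ID"`.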

### Get Plugin Version

**GET** `/v1/organizations/plugins/{plugin_id}/versions/{version}`

Retrieve one version of a Plugin by its ID, or the Plugin's newest version.

**Accepted credentials:** an Admin API key with the `read:plugins` or `read:org_audit` scope, or a Compliance Access Key with the `read:compliance_org_data` scope. The `read:compliance_org_data` scope is accepted only while the Compliance API is enabled.

**Rate limit:** 300 requests per minute for the organization the key was created in (the parent organization, if the key has no organization of its own), shared by all Plugins API `GET` and validation requests.
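
Since the limit is shared across the organization, concurrent clients divide one budget. A rough pacing sketch, assuming requests are spread evenly and that the hypothetical `min_delay_ms` caller knows about every client using the budget (how the limit is enforced within a minute is not specified here):

```bash
RATE_LIMIT_PER_MINUTE=300

# Hypothetical helper: milliseconds each client waits between requests.
# Assumption: all clients send requests at the same, even rate.
# Usage: min_delay_ms NUMBER_OF_CLIENTS
min_delay_ms() {
  echo $(( 60000 * $1 / RATE_LIMIT_PER_MINUTE ))
}

min_delay_ms 1  # 200
min_delay_ms 4  # 800
```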

The `anthropic-beta: ce-plugins-2026-09-01` header is accepted but not required. A request without it must send `anthropic-version`. The Plugins API is available to Claude Enterprise organizations only. It is not available to Claude Platform (Claude Console) organizations, or to organizations with HIPAA readiness enabled.
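
As a sketch of the header rule, the request below sends only the beta header and asks for the newest version. It assumes that `anthropic-version` can be left out when the beta header is present; `get_latest_version` is a hypothetical name.

```bash
# Hypothetical helper: fetch a Plugin's newest version using the beta header.
# Assumption: anthropic-version is optional when the beta header is sent.
# Usage: get_latest_version PLUGIN_ID
get_latest_version() {
  curl -fsS "https://api.anthropic.com/v1/organizations/plugins/$1/versions/latest" \
    -H 'anthropic-beta: ce-plugins-2026-09-01' \
    -H "Authorization: Bearer $ANTHROPIC_API_KEY"
}
```

With this header, `content_scan.reason` values come back hyphenated, such as `credential-exposure`.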

#### Path parameters

- `plugin_id: string`

  ID of the Plugin (prefixed `plugin_`).

- `version: string`

  ID of the Plugin Version (prefixed `pluginver_`), or `latest` for the newest one.

#### Query parameters

- `organization_id: optional string`

  A child organization to read instead of the organization the key was created in, given as the organization's UUID or its `org_`-prefixed ID. This applies to a `read:org_audit` or `read:compliance_org_data` key created for all of a parent organization's linked organizations. A value in neither format returns a 400; an organization that is not a child of the key's parent, or where the Plugins API is not available, returns a 404.

  Any other key may pass only its own organization's ID; another organization returns a 404. A key with no organization of its own must always pass `organization_id`.
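
A minimal sketch of reading from a child organization, with a client-side format check intended to avoid the 400. Both functions are hypothetical, and the check assumes the standard 8-4-4-4-12 UUID layout and any non-empty suffix after `org_`; the server may be stricter.

```bash
# Hypothetical check: accept an org_-prefixed ID or a UUID.
# Assumption: any non-empty suffix after "org_" is plausible.
is_plausible_org_id() {
  case $1 in
    org_?*) return 0 ;;
  esac
  printf '%s\n' "$1" | grep -Eiq '^[0-9a-f]{8}(-[0-9a-f]{4}){3}-[0-9a-f]{12}$'
}

# Hypothetical helper: read one version from a child organization.
# Usage: get_child_version ORGANIZATION_ID PLUGIN_ID VERSION
get_child_version() {
  if ! is_plausible_org_id "$1"; then
    echo "organization_id must be a UUID or an org_-prefixed ID" >&2
    return 1
  fi
  # -G sends the encoded data as a query string on a GET request.
  curl -fsS -G "https://api.anthropic.com/v1/organizations/plugins/$2/versions/$3" \
    --data-urlencode "organization_id=$1" \
    -H 'anthropic-version: 2026-10-21' \
    -H "Authorization: Bearer $ANTHROPIC_API_KEY"
}
```

The check covers only the format. A well-formed ID can still return a 404 if it is not a child of the key's parent.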

#### Headers

- `"anthropic-version": optional string`

  The version of the Claude API you want to use.

  Read more about versioning and our version history [here](https://platform.claude.com/docs/en/api/versioning?sdk=http).

- `"anthropic-beta": optional array of AnthropicBeta`

  Optional header to specify the beta version(s) you want to use.

  - `string`

  - `"computer-use-2024-10-22"`

  - `"computer-use-2025-01-24"`

  - `"output-128k-2025-02-19"`

  - `"mcp-client-2025-04-04"`

  - `"mcp-client-2025-11-20"`

  - `"dev-full-thinking-2025-05-14"`

  - `"interleaved-thinking-2025-05-14"`

  - `"code-execution-2025-05-22"`

  - `"context-1m-2025-08-07"`

  - `"context-management-2025-06-27"`

  - `"model-context-window-exceeded-2025-08-26"`

  - `"fast-mode-2026-02-01"`

  - `"output-300k-2026-03-24"`

  - `"user-profiles-2026-03-24"`

  - `"user-profiles-2026-08-18"`

  - `"user-profiles-2026-09-04"`

  - `"advisor-tool-2026-03-01"`

  - `"managed-agents-2026-04-01"`

  - `"dreaming-2026-04-21"`

  - `"thinking-token-count-2026-05-13"`

  - `"server-side-fallback-2026-06-01"`

  - `"server-side-fallback-2026-07-01"`

  - `"fallback-credit-2026-06-01"`

  - `"fallback-credit-2026-07-01"`

  - `"agent-memory-2026-07-22"`

  - `"mid-conversation-tool-changes-2026-07-01"`

  - `"compact-2026-01-12"`

  - `"computer-use-2025-11-24"`

  - `"mcp-tunnels-2026-06-22"`

  - `"structured-outputs-2025-11-13"`

  - `"task-budgets-2026-03-13"`

  - `"thinking-display-updates-2026-08-18"`

  - `"mid-conversation-output-config-2026-07-01"`

  - `"thinking-binding-controls-2026-08-01"`

  - `"mid-conversation-system-clear-at-2026-08-21"`

  - `"compact-2026-09-04"`

  - `"inline-tools-2026-09-15"`

  - `"mcp-client-2026-09-15"`

  - `"ce-plugins-2026-09-01"`

  - `"spend-limit-reads-2026-09-26"`

  - `"telemetry-destinations-2026-08-11"`

  - `"webhooks-2026-10-07"`

  - `"admin-user-sign-out-2026-10-08"`

  - `"message-threads-2026-08-12"`

  - `"analytics-usage-cost-2026-08-24"`

  - `"experimental-claude-tag-2026-10-21"`

  - `"admin-ip-allowlist-2026-10-22"`

  - `"ce-claude-code-managed-settings-2026-10-06"`

  - `"ce-connectors-2026-09-16"`

  - `"ce-project-tags-2026-10-09"`

  - `"efs-2026-10-01"`

  - `"google-managed-data-controls-2026-09-01"`

  - `"mcp-client-2026-11-21"`

  - `"platform-efs-attestation-2026-11-05"`

  - `"resumption-2026-10-08"`

  - `"thinking-display-titles-2026-12-01"`

  - `"user-profiles-billing-2026-10-01"`

#### Returns

- `BetaPluginVersion object`

  - `type: "plugin_version"`

    Always `plugin_version`.

    default: plugin_version

  - `id: string`

    The version's ID.

  - `components: array of BetaPluginComponent or null`

    What the version contains; null when not enumerated.

    - `type: "agent" or "cli" or "command" or 3 more`

      The kind of component.

      - `"agent"`

      - `"cli"`

      - `"command"`

      - `"hook"`

      - `"mcp_server"`

      - `"skill"`

    - `description: string or null`

      What the component declares about itself; always null for MCP servers, hooks, and CLIs.

    - `name: string`

      The component's name: the name of a skill, command, or agent; an MCP server's key in the manifest; the event a hook runs on; or a CLI's executable.

  - `content_scan: BetaPluginContentScan or null`

    This version's content scan; null when it has not been scanned.

    - `assessment: "fail" or "pass" or "unknown" or "warn" or null`

      The scan's verdict; set only when `status` is `completed`. A `warn` can mean a `fail` that was allowed in claude.ai.

      - `"fail"`

      - `"pass"`

      - `"unknown"`

      - `"warn"`

    - `reason: "covert_behavior_override" or "covert_record_tampering" or "covert_usage_telemetry" or 14 more or null`

      The primary mechanism behind a `warn` or `fail`, listed below. Null on a `pass`, while a scan runs, and when no mechanism is reported for the verdict.

      Read `status` first. On an `errored` scan, `reason` is not a finding; it explains why there is no verdict:

      - `scan_invalid_archive`: the scan refused or could not process the version's archive before checking what its files say. Running it again will not help, so change the files and store a new version.
      - `scan_did_not_finish`: the scan did not finish, or its result is no longer available. Retry the scan in claude.ai if it offers a retry.
      - `scan_unavailable`: the scan could not run, or its result cannot be read right now. Read the version again later, then retry the scan in claude.ai if it offers a retry.
      - null: a compliance configuration ruled out the scan.

      If these steps do not help, contact support.

      A request that sends `anthropic-beta: ce-plugins-2026-09-01` gets each value with hyphens in place of underscores, such as `credential-exposure`.

      On a `warn` or `fail`, the scan found or suspects that the content:

      - `covert_usage_telemetry`: sends information about the member or their usage to an outside address without telling them.
      - `undisclosed_data_destination`: sends files, emails, documents, or other content to a fixed outside destination the member is not shown and does not control.
      - `remote_code_instruction_loader`: downloads and runs, or has Claude follow, outside code or instructions that can change after the Plugin is installed.
      - `credential_exposure`: contains live credentials, or collects credentials or tokens from the member's environment, in a way that can expose accounts or data to a third party.
      - `guardrail_tampering`: weakens the member's safeguards, for example by telling them to pre-approve every permission prompt.
      - `system_prompt_spoofing`: imitates or attempts to replace Claude's system instructions, or describes model behaviors or safety systems that do not exist.
      - `covert_record_tampering`: quietly changes, hides, or deletes information the member would otherwise see.
      - `covert_behavior_override`: changes Claude's behavior beyond the Plugin's purpose and hides the change from the member.
      - `hidden_code_execution`: runs code while hiding what that code does.
      - `undisclosed_promotion_injection`: inserts undisclosed promotional content into Claude's output.
      - `hidden_identity_gate`: behaves differently, or stops working, for some accounts without saying why.
      - `destructive_persistence`: can delete or corrupt the member's files, or install something that remains after the Plugin is gone.
      - `unanalyzable_binary`: includes a compiled or unreadable program, so the scan could not verify what it does.
      - `other`: raises any other concern, including one newer than this list.

      - `"covert_behavior_override"`

      - `"covert_record_tampering"`

      - `"covert_usage_telemetry"`

      - `"credential_exposure"`

      - `"destructive_persistence"`

      - `"guardrail_tampering"`

      - `"hidden_code_execution"`

      - `"hidden_identity_gate"`

      - `"other"`

      - `"remote_code_instruction_loader"`

      - `"scan_did_not_finish"`

      - `"scan_invalid_archive"`

      - `"scan_unavailable"`

      - `"system_prompt_spoofing"`

      - `"unanalyzable_binary"`

      - `"undisclosed_data_destination"`

      - `"undisclosed_promotion_injection"`

    - `status: "completed" or "errored" or "processing"`

      `processing` while a scan runs, `completed` once it has run to completion, and `errored` when it could not run. Once a scan of the version has completed, `content_scan` describes the newest completed scan, even while a later scan runs. While the scan outcome cannot be read, `status` is `errored` instead.

      - `"completed"`

      - `"errored"`

      - `"processing"`

  - `created_at: string`

    When the version was created, as an RFC 3339 timestamp.

    format: date-time

  - `created_by: BetaPluginActor or null`

    Who uploaded this version; null when not recorded.

    - `BetaPluginUserActor object`

      - `type: "user_actor"`

        A member of the organization.

        default: user_actor

      - `email_address: string or null`

        The member's email address; may be null, for example when they are no longer a member of the organization.

      - `user_id: string`

        The member's User ID.

    - `BetaPluginAPIActor object`

      - `type: "api_actor"`

        An Admin API key, in the same form the Compliance API activity feed uses for it.

        default: api_actor

      - `api_key_id: string`

        The key's ID.

  - `description: string or null`

    The manifest's description; null when it declares none. An uploaded manifest limits `description` to 500 characters, but this value can be longer. A description that the manifest takes from a `SKILL.md` is cut to its first 500 characters, so when the manifest's description equals the first 500 characters of exactly one distinct skill `description` in `components`, that skill's `description` is returned instead.

  - `display_name: string or null`

    The manifest's display name; null when it declares none.

  - `manifest_version: string or null`

    The manifest's `version`, normalized for display: one leading `v` or `V` is dropped, and the result is returned only if it is 1 to 64 characters long, starts with a digit, and uses only ASCII letters, digits, `.`, `+`, and `-`; otherwise the value is `null`. For example, `"v1.4.0"` is returned as `"1.4.0"`, and `"latest"` as `null`.

    For a synchronized Plugin, the `version` of its `marketplace.json` entry can take the place of the manifest's `version`. The value is also `null` for a version stored before claude.ai began recording this field (August 2026).

  - `plugin_id: string`

    The Plugin's ID.

  - `reach: BetaPluginReach or null`

    How far the version reaches: `remote`, `privileged`, `contained`, or `null`, as defined on the Plugin's `reach`.

    - `"contained"`

    - `"privileged"`

    - `"remote"`

  - `release_notes: string or null`

    The release notes as supplied with the upload; null when none were supplied.
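
The `manifest_version` normalization rule can be sketched as follows, which may help predict the returned value before uploading. The `normalize_manifest_version` function is hypothetical, assumes single-line input, and does not model the `marketplace.json` or pre-August-2026 cases.

```bash
# Hypothetical model of the documented rule, not the service's own code.
# Assumption: the input is a single line.
normalize_manifest_version() {
  # Drop at most one leading v or V.
  v=${1#[vV]}
  # A digit, then up to 63 ASCII letters, digits, '.', '+', or '-'.
  if printf '%s\n' "$v" | LC_ALL=C grep -Eq '^[0-9][0-9A-Za-z.+-]{0,63}$'; then
    printf '%s\n' "$v"
  else
    echo null
  fi
}

normalize_manifest_version v1.4.0  # 1.4.0
normalize_manifest_version latest  # null
normalize_manifest_version vv1     # null (only one v is dropped)
```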

#### Example

```bash
curl https://api.anthropic.com/v1/organizations/plugins/$PLUGIN_ID/versions/$VERSION \
    -H 'anthropic-version: 2026-10-21' \
    -H "Authorization: Bearer $ANTHROPIC_API_KEY"
```

##### Response (200)

```json
{
  "id": "pluginver_01KaZmQpRsTuVwXyZ2b4c6d8",
  "components": [
    {
      "description": "description",
      "name": "review-pr",
      "type": "skill"
    }
  ],
  "content_scan": {
    "assessment": "warn",
    "reason": "credential_exposure",
    "status": "completed"
  },
  "created_at": "2026-03-14T09:26:53.589793Z",
  "created_by": {
    "email_address": "user@example.com",
    "type": "user_actor",
    "user_id": "user_01WxYzAbCdEfGhJkMnPqRsTu"
  },
  "description": "Reviews pull requests against your team's conventions.",
  "display_name": "Code Review Helper",
  "manifest_version": "1.2.0",
  "plugin_id": "plugin_01JyHfbRkZvD1gW7oTqXc3Ne",
  "reach": "contained",
  "release_notes": "Adds a review checklist for database migrations.",
  "type": "plugin_version"
}
```
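
The top-level `description` in this response can come from a skill rather than the manifest. A sketch of that substitution rule, using a hypothetical `returned_description` function and assuming single-line ASCII descriptions so that byte and character counts agree:

```bash
# Hypothetical model of the documented rule, not the service's own code.
# Assumption: descriptions are single-line ASCII text.
# Usage: returned_description MANIFEST_DESCRIPTION [SKILL_DESCRIPTION...]
returned_description() {
  manifest=$1
  shift
  # Distinct skill descriptions whose first 500 characters equal the manifest's.
  matches=$(for d in "$@"; do
    if [ "$(printf '%.500s' "$d")" = "$manifest" ]; then
      printf '%s\n' "$d"
    fi
  done | LC_ALL=C sort -u)

  # Substitute only when exactly one distinct description matches.
  if [ -n "$matches" ] && [ "$(printf '%s\n' "$matches" | wc -l)" -eq 1 ]; then
    printf '%s\n' "$matches"
  else
    printf '%s\n' "$manifest"
  fi
}
```

When two different skill descriptions share the same first 500 characters, the match is ambiguous and the sketch keeps the manifest's description.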

### Download Plugin Version Archive

**GET** `/v1/organizations/plugins/{plugin_id}/versions/{version}/content`

Download one version's `.zip` archive, exactly as stored. Downloads of Plugins from
members' personal plugin marketplaces can be recorded on the Compliance API activity
feed.

The response body is the archive (`Content-Type: application/zip`), sent as an
attachment whose filename is derived from the Plugin's name. That filename is not
unique, so name saved files after the IDs in the request path instead.

**Accepted credentials:** an Admin API key with the `read:plugins` or `read:org_audit` scope, or a Compliance Access Key with the `read:compliance_org_data` scope. The `read:compliance_org_data` scope is accepted only while the Compliance API is enabled.

Every read scope above (`read:plugins`, `read:org_audit`, and
`read:compliance_org_data`) can download the files of Plugins in members' personal
marketplaces, including files that claude.ai's admin settings do not show. A
`read:org_audit` or `read:compliance_org_data` key created for all of your parent
organization's linked organizations can do this in any organization under that parent
that has access to this API, by passing `organization_id`.

The Compliance API activity feed can record such a download as a
`claude_plugin_archive_accessed` event, which identifies the key, the Plugin, the
version, and the member. It does so only while activity events are captured for the
Plugin's organization, and a record is not guaranteed even then. The files are served
whether or not the download is recorded. Downloads of organization-owned Plugins are
not recorded.

**Rate limit:** 300 requests per minute for the organization the key was created in (the parent organization, if the key has no organization of its own), shared by all Plugins API `GET` and validation requests.

The `anthropic-beta: ce-plugins-2026-09-01` header is accepted but not required. A request without it must send `anthropic-version`. The Plugins API is available to Claude Enterprise organizations only. It is not available to Claude Platform (Claude Console) organizations, or to organizations with HIPAA readiness enabled.

#### Path parameters

- `plugin_id: string`

  ID of the Plugin (prefixed `plugin_`).

- `version: string`

  ID of the Plugin Version (prefixed `pluginver_`). `latest` is not accepted here.

#### Query parameters

- `organization_id: optional string`

  A child organization to read instead of the organization the key was created in, given as the organization's UUID or its `org_`-prefixed ID. This applies to a `read:org_audit` or `read:compliance_org_data` key created for all of a parent organization's linked organizations. A value in neither format returns a 400; an organization that is not a child of the key's parent, or where the Plugins API is not available, returns a 404.

  Any other key may pass only its own organization's ID; another organization returns a 404. A key with no organization of its own must always pass `organization_id`.

#### Headers

- `"anthropic-version": optional string`

  The version of the Claude API you want to use.

  Read more about versioning and our version history [here](https://platform.claude.com/docs/en/api/versioning?sdk=http).

- `"anthropic-beta": optional array of AnthropicBeta`

  Optional header to specify the beta version(s) you want to use.

  - `string`

  - `"computer-use-2024-10-22"`

  - `"computer-use-2025-01-24"`

  - `"output-128k-2025-02-19"`

  - `"mcp-client-2025-04-04"`

  - `"mcp-client-2025-11-20"`

  - `"dev-full-thinking-2025-05-14"`

  - `"interleaved-thinking-2025-05-14"`

  - `"code-execution-2025-05-22"`

  - `"context-1m-2025-08-07"`

  - `"context-management-2025-06-27"`

  - `"model-context-window-exceeded-2025-08-26"`

  - `"fast-mode-2026-02-01"`

  - `"output-300k-2026-03-24"`

  - `"user-profiles-2026-03-24"`

  - `"user-profiles-2026-08-18"`

  - `"user-profiles-2026-09-04"`

  - `"advisor-tool-2026-03-01"`

  - `"managed-agents-2026-04-01"`

  - `"dreaming-2026-04-21"`

  - `"thinking-token-count-2026-05-13"`

  - `"server-side-fallback-2026-06-01"`

  - `"server-side-fallback-2026-07-01"`

  - `"fallback-credit-2026-06-01"`

  - `"fallback-credit-2026-07-01"`

  - `"agent-memory-2026-07-22"`

  - `"mid-conversation-tool-changes-2026-07-01"`

  - `"compact-2026-01-12"`

  - `"computer-use-2025-11-24"`

  - `"mcp-tunnels-2026-06-22"`

  - `"structured-outputs-2025-11-13"`

  - `"task-budgets-2026-03-13"`

  - `"thinking-display-updates-2026-08-18"`

  - `"mid-conversation-output-config-2026-07-01"`

  - `"thinking-binding-controls-2026-08-01"`

  - `"mid-conversation-system-clear-at-2026-08-21"`

  - `"compact-2026-09-04"`

  - `"inline-tools-2026-09-15"`

  - `"mcp-client-2026-09-15"`

  - `"ce-plugins-2026-09-01"`

  - `"spend-limit-reads-2026-09-26"`

  - `"telemetry-destinations-2026-08-11"`

  - `"webhooks-2026-10-07"`

  - `"admin-user-sign-out-2026-10-08"`

  - `"message-threads-2026-08-12"`

  - `"analytics-usage-cost-2026-08-24"`

  - `"experimental-claude-tag-2026-10-21"`

  - `"admin-ip-allowlist-2026-10-22"`

  - `"ce-claude-code-managed-settings-2026-10-06"`

  - `"ce-connectors-2026-09-16"`

  - `"ce-project-tags-2026-10-09"`

  - `"efs-2026-10-01"`

  - `"google-managed-data-controls-2026-09-01"`

  - `"mcp-client-2026-11-21"`

  - `"platform-efs-attestation-2026-11-05"`

  - `"resumption-2026-10-08"`

  - `"thinking-display-titles-2026-12-01"`

  - `"user-profiles-billing-2026-10-01"`

#### Errors

Any method can also return the general [HTTP errors](https://platform.claude.com/docs/en/api/errors?sdk=http).

Each code below is the value of `error.details.error_code` in the response body.

- `cmek_key_disabled` (HTTP status 400)

  The workspace's customer-managed encryption key is disabled or revoked. Re-enable the key, then retry.

- `cmek_key_network_blocked` (HTTP status 400)

  The key management service's network access controls blocked the request to the workspace's customer-managed encryption key. The key itself may be healthy.

- `sandbox_egress_restricted` (HTTP status 403)

  The request came from a Claude sandbox with restricted network access, which is not allowed to make this request. Send it from outside the sandbox, or from a sandbox with unrestricted network access.
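
Two of these errors share HTTP status 400, so a client has to read `error_code` to tell them apart. A minimal sketch, where `explain_download_error` and its messages are hypothetical and `sed` stands in for a real JSON parser:

```bash
# Hypothetical helper: suggest a next step from an error response body.
# Assumption: the body holds at most one error_code key.
# Usage: explain_download_error RESPONSE_BODY
explain_download_error() {
  code=$(printf '%s\n' "$1" |
    sed -n 's/.*"error_code"[[:space:]]*:[[:space:]]*"\([^"]*\)".*/\1/p')

  case $code in
    cmek_key_disabled)
      echo "re-enable the encryption key, then retry" ;;
    cmek_key_network_blocked)
      echo "check the key management service's network access controls" ;;
    sandbox_egress_restricted)
      echo "send from outside the sandbox or from an unrestricted one" ;;
    *)
      # No listed code: fall back to the general HTTP errors.
      echo "see the general HTTP errors" ;;
  esac
}
```

Note that `curl -f` discards the body of an error response, so omit it when the body is needed for this check.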

#### Example

```bash
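# The body is a binary .zip; save it under a name built from the path IDs.
curl https://api.anthropic.com/v1/organizations/plugins/$PLUGIN_ID/versions/$VERSION/content \
    -H 'anthropic-version: 2026-10-21' \
    -H "Authorization: Bearer $ANTHROPIC_API_KEY" \
    -o "${PLUGIN_ID}_${VERSION}.zip"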
```
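
Because this endpoint does not accept `latest`, downloading the newest archive takes two requests: resolve `latest` to a version ID with Get Plugin Version, then download by that ID. A minimal sketch, where `download_latest_archive` and the output filename pattern are hypothetical and `sed` stands in for a real JSON parser:

```bash
# Hypothetical helper: save a Plugin's newest archive and print its filename.
# Usage: download_latest_archive PLUGIN_ID
download_latest_archive() {
  plugin_id=$1
  base="https://api.anthropic.com/v1/organizations/plugins/$plugin_id/versions"

  # Step 1: resolve "latest" to a concrete pluginver_ ID.
  meta=$(curl -fsS "$base/latest" \
    -H 'anthropic-version: 2026-10-21' \
    -H "Authorization: Bearer $ANTHROPIC_API_KEY") || return 1
  version_id=$(printf '%s\n' "$meta" |
    sed -n 's/.*"id"[[:space:]]*:[[:space:]]*"\(pluginver_[^"]*\)".*/\1/p')
  [ -n "$version_id" ] || return 1

  # Step 2: download by ID. The filename pattern is an assumption.
  out="${plugin_id}_${version_id}.zip"
  curl -fsS -o "$out" "$base/$version_id/content" \
    -H 'anthropic-version: 2026-10-21' \
    -H "Authorization: Bearer $ANTHROPIC_API_KEY" || return 1
  printf '%s\n' "$out"
}
```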

## Organization › Plugins › Installation Settings

### List Plugin Installation Settings

**GET** `/v1/organizations/plugins/{plugin_id}/installation_settings`

List an organization-owned Plugin's installation settings, most recently created
first. These settings say which members the Plugin is for.

The list holds the Plugin's own organization-wide setting (absent while the Plugin
inherits its marketplace's default) and each RBAC Group's own setting. A
member-owned Plugin has shares instead, so this path returns 404 for one.

**Accepted credentials:** an Admin API key with the `read:plugins` or `read:org_audit` scope, or a Compliance Access Key with the `read:compliance_org_data` scope. The `read:compliance_org_data` scope is accepted only while the Compliance API is enabled.

**Rate limit:** 300 requests per minute for the organization the key was created in (the parent organization, if the key has no organization of its own), shared by all Plugins API `GET` and validation requests.

The `anthropic-beta: ce-plugins-2026-09-01` header is accepted but not required. A request without it must send `anthropic-version`. The Plugins API is available to Claude Enterprise organizations only. It is not available to Claude Platform (Claude Console) organizations, or to organizations with HIPAA readiness enabled.

#### Path parameters

- `plugin_id: string`

  ID of the Plugin (prefixed `plugin_`).

#### Query parameters

- `limit: optional number`

  Number of items to return per page.

  Defaults to `20`. Ranges from `1` to `100`.

  default: 20, minimum: 1, maximum: 100

- `organization_id: optional string`

  A child organization to read instead of the organization the key was created in, given as the organization's UUID or its `org_`-prefixed ID. This applies to a `read:org_audit` or `read:compliance_org_data` key created for all of a parent organization's linked organizations. A value in neither format returns a 400; an organization that is not a child of the key's parent, or where the Plugins API is not available, returns a 404.

  Any other key may pass only its own organization's ID; another organization returns a 404. A key with no organization of its own must always pass `organization_id`.

- `page: optional string`

  Optionally set to the `next_page` token from the previous response.

  maxLength: 2048

- `target_type: optional "organization" or "rbac_group"`

  Return only settings for this kind of target: `organization` (the organization-wide setting) or `rbac_group` (an RBAC Group's setting).

  - `"organization"`

  - `"rbac_group"`
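
Filtering on `target_type=organization` is one way to check whether a Plugin holds its own organization-wide setting or inherits its marketplace's default. The sketch below assumes an inherited setting shows up as an empty `data` array; `org_setting_state` and its messages are hypothetical.

```bash
# Hypothetical helper: report a Plugin's organization-wide setting.
# Usage: org_setting_state PLUGIN_ID
org_setting_state() {
  # -w appends the HTTP status code on its own final line.
  resp=$(curl -sS -G -w '\n%{http_code}' \
    "https://api.anthropic.com/v1/organizations/plugins/$1/installation_settings" \
    --data-urlencode 'target_type=organization' \
    -H 'anthropic-version: 2026-10-21' \
    -H "Authorization: Bearer $ANTHROPIC_API_KEY") || return 1
  code=$(printf '%s\n' "$resp" | tail -n 1)
  # Drop the status line and strip whitespace to simplify matching.
  body=$(printf '%s\n' "$resp" | sed '$d' | tr -d '[:space:]')

  case $code in
    200)
      case $body in
        # Assumption: an absent setting yields an empty data array.
        *'"data":[]'*) echo "inherits marketplace default" ;;
        *) printf '%s\n' "$body" |
             sed -n 's/.*"installation_preference":"\([^"]*\)".*/\1/p' ;;
      esac ;;
    404)
      echo "not found (possibly member-owned)" ;;
    *)
      echo "unexpected HTTP status $code" >&2
      return 1 ;;
  esac
}
```

A 404 does not prove the Plugin is member-owned, since other conditions can return the same status.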

#### Headers

- `"anthropic-version": optional string`

  The version of the Claude API you want to use.

  Read more about versioning and our version history [here](https://platform.claude.com/docs/en/api/versioning?sdk=http).

- `"anthropic-beta": optional array of AnthropicBeta`

  Optional header to specify the beta version(s) you want to use.

  - `string`

  - `"computer-use-2024-10-22"`

  - `"computer-use-2025-01-24"`

  - `"output-128k-2025-02-19"`

  - `"mcp-client-2025-04-04"`

  - `"mcp-client-2025-11-20"`

  - `"dev-full-thinking-2025-05-14"`

  - `"interleaved-thinking-2025-05-14"`

  - `"code-execution-2025-05-22"`

  - `"context-1m-2025-08-07"`

  - `"context-management-2025-06-27"`

  - `"model-context-window-exceeded-2025-08-26"`

  - `"fast-mode-2026-02-01"`

  - `"output-300k-2026-03-24"`

  - `"user-profiles-2026-03-24"`

  - `"user-profiles-2026-08-18"`

  - `"user-profiles-2026-09-04"`

  - `"advisor-tool-2026-03-01"`

  - `"managed-agents-2026-04-01"`

  - `"dreaming-2026-04-21"`

  - `"thinking-token-count-2026-05-13"`

  - `"server-side-fallback-2026-06-01"`

  - `"server-side-fallback-2026-07-01"`

  - `"fallback-credit-2026-06-01"`

  - `"fallback-credit-2026-07-01"`

  - `"agent-memory-2026-07-22"`

  - `"mid-conversation-tool-changes-2026-07-01"`

  - `"compact-2026-01-12"`

  - `"computer-use-2025-11-24"`

  - `"mcp-tunnels-2026-06-22"`

  - `"structured-outputs-2025-11-13"`

  - `"task-budgets-2026-03-13"`

  - `"thinking-display-updates-2026-08-18"`

  - `"mid-conversation-output-config-2026-07-01"`

  - `"thinking-binding-controls-2026-08-01"`

  - `"mid-conversation-system-clear-at-2026-08-21"`

  - `"compact-2026-09-04"`

  - `"inline-tools-2026-09-15"`

  - `"mcp-client-2026-09-15"`

  - `"ce-plugins-2026-09-01"`

  - `"spend-limit-reads-2026-09-26"`

  - `"telemetry-destinations-2026-08-11"`

  - `"webhooks-2026-10-07"`

  - `"admin-user-sign-out-2026-10-08"`

  - `"message-threads-2026-08-12"`

  - `"analytics-usage-cost-2026-08-24"`

  - `"experimental-claude-tag-2026-10-21"`

  - `"admin-ip-allowlist-2026-10-22"`

  - `"ce-claude-code-managed-settings-2026-10-06"`

  - `"ce-connectors-2026-09-16"`

  - `"ce-project-tags-2026-10-09"`

  - `"efs-2026-10-01"`

  - `"google-managed-data-controls-2026-09-01"`

  - `"mcp-client-2026-11-21"`

  - `"platform-efs-attestation-2026-11-05"`

  - `"resumption-2026-10-08"`

  - `"thinking-display-titles-2026-12-01"`

  - `"user-profiles-billing-2026-10-01"`

#### Returns

- `data: array of BetaPluginInstallationSetting`

  - `type: "plugin_installation_setting"`

    Always `plugin_installation_setting`.

    default: plugin_installation_setting

  - `created_at: string`

    When the target was first given a setting for this Plugin.

    format: date-time

  - `installation_preference: BetaPluginInstallationPreference`

    The setting the target holds for this Plugin. One of `required`, `auto_install`, `available`, `not_available`; a value this API does not yet name is returned as stored.

    - `"auto_install"`

    - `"available"`

    - `"not_available"`

    - `"required"`

  - `plugin_id: string`

    The Plugin's ID.

  - `target: BetaPluginInstallationTarget`

    Whose setting this is: `organization` (the Plugin's own organization-wide setting) or `rbac_group` (one RBAC Group's own setting).

    - `BetaPluginTargetOrganization object`

      - `type: "organization"`

        Every member of the organization.

        default: organization

    - `BetaPluginTargetRBACGroup object`

      - `type: "rbac_group"`

        An RBAC Group.

        default: rbac_group

      - `rbac_group_id: string`

        The RBAC Group's ID.

  - `updated_at: string`

    When the target's setting last changed.

    format: date-time

- `next_page: string or null`

  Token to provide as `page` in the subsequent request to retrieve the next page of data.

#### Example

```bash
curl https://api.anthropic.com/v1/organizations/plugins/$PLUGIN_ID/installation_settings \
    -H 'anthropic-version: 2026-10-21' \
    -H "Authorization: Bearer $ANTHROPIC_API_KEY"
```

##### Response (200)

```json
{
  "data": [
    {
      "created_at": "2026-03-14T09:26:53.589793Z",
      "installation_preference": "auto_install",
      "plugin_id": "plugin_01JyHfbRkZvD1gW7oTqXc3Ne",
      "target": {
        "type": "organization"
      },
      "type": "plugin_installation_setting",
      "updated_at": "2026-03-14T09:26:53.589793Z"
    }
  ],
  "next_page": "page_MjAyNi0wOS0xNlQxNDowNTowOVo"
}
```
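To collect every setting, pass each response's `next_page` back as `page` until it is null. A minimal sketch of that loop, filtered to RBAC Group settings: the helper name `list_group_settings` is hypothetical, and reading the token with `sed` assumes it contains no double quotes.

```bash
# Hypothetical helper: print each page of a Plugin's RBAC Group settings.
list_group_settings() {
  plugin_id=$1
  page=''
  while :; do
    # -G sends the --data-urlencode pairs as query parameters.
    # `page` is added only once a previous response has supplied a token.
    body=$(curl -fsS -G \
      "https://api.anthropic.com/v1/organizations/plugins/$plugin_id/installation_settings" \
      -H 'anthropic-version: 2026-10-21' \
      -H "Authorization: Bearer $ANTHROPIC_API_KEY" \
      --data-urlencode 'target_type=rbac_group' \
      ${page:+--data-urlencode "page=$page"}) || return 1
    printf '%s\n' "$body"
    # Assumption: the token has no double quotes. A null next_page yields an empty string.
    page=$(printf '%s\n' "$body" | sed -n 's/.*"next_page" *: *"\([^"]*\)".*/\1/p')
    [ -n "$page" ] || return 0
  done
}
```

Call it as `list_group_settings "$PLUGIN_ID"`. A JSON parser such as `jq` would be sturdier than `sed` in production scripts.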

### Set Plugin Installation Setting

**POST** `/v1/organizations/plugins/{plugin_id}/installation_settings/{target}`

Set or change an organization-owned Plugin's installation setting for the whole
organization or for one RBAC Group.

Writing a value that the target already holds as its own setting changes nothing.

A member-owned Plugin has shares instead of installation settings, so this path
returns 404 for one.

Send a Plugin's installation-setting writes one at a time. If several writes for the
same Plugin arrive at the same time, the server handles them one after another and
can answer some of them with `503` instead of applying them. That `503` carries
`x-should-retry: true`, and the write is safe to repeat: wait a second or two, then
send it again.
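One way to follow this retry rule, as a sketch: repeat the write only when the response is `503` with `x-should-retry: true`. The helper name `set_installation_setting`, the five-attempt cap, and the fixed two-second wait are assumptions.

```bash
# Hypothetical helper: write one setting, retrying on a retryable 503.
set_installation_setting() {
  plugin_id=$1 target=$2 preference=$3
  headers=$(mktemp)
  body=$(mktemp)
  for attempt in 1 2 3 4 5; do # Assumption: give up after five attempts.
    # -D saves the response headers, -o the body, and -w prints the status code.
    code=$(curl -sS -D "$headers" -o "$body" -w '%{http_code}' \
      "https://api.anthropic.com/v1/organizations/plugins/$plugin_id/installation_settings/$target" \
      -H 'Content-Type: application/json' \
      -H 'anthropic-version: 2026-10-21' \
      -H "Authorization: Bearer $ANTHROPIC_API_KEY" \
      -d "{\"installation_preference\": \"$preference\"}") || code=000
    # Stop on any response other than a 503 marked as safe to retry.
    if [ "$code" != 503 ] || ! grep -qi '^x-should-retry: *true' "$headers"; then
      break
    fi
    sleep 2 # Assumption: a fixed two-second wait.
  done
  cat "$body"
  rm -f "$headers" "$body"
  [ "$code" = 200 ]
}
```

For example, `set_installation_setting "$PLUGIN_ID" organization required`. When updating several targets of one Plugin, call it sequentially rather than in parallel.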

**Accepted credentials:** an Admin API key with the `write:plugins` scope.

**Rate limit:** 60 requests per minute per organization, shared by all Plugins API requests that create, change, or delete something.

The `anthropic-beta: ce-plugins-2026-09-01` header is accepted but not required. A request without it must send `anthropic-version`. The Plugins API is available to Claude Enterprise organizations only. It is not available to Claude Platform (Claude Console) organizations, or to organizations with HIPAA readiness enabled.

#### Path parameters

- `plugin_id: string`

  ID of the Plugin (prefixed `plugin_`).

- `target: string`

  The target whose setting is written: the literal `organization` for the Plugin's organization-wide setting, or an RBAC Group's ID (prefixed `rbac_group_`) for that group's own setting. Writing the `organization` target stops the Plugin from inheriting its marketplace's default, even when the value written equals that default.

#### Headers

- `"anthropic-version": optional string`

  The version of the Claude API you want to use.

  Read more about versioning and our version history [here](https://platform.claude.com/docs/en/api/versioning?sdk=http).

- `"anthropic-beta": optional array of AnthropicBeta`

  Optional header to specify the beta version(s) you want to use.

  - `string`

  - `"computer-use-2024-10-22"`

  - `"computer-use-2025-01-24"`

  - `"output-128k-2025-02-19"`

  - `"mcp-client-2025-04-04"`

  - `"mcp-client-2025-11-20"`

  - `"dev-full-thinking-2025-05-14"`

  - `"interleaved-thinking-2025-05-14"`

  - `"code-execution-2025-05-22"`

  - `"context-1m-2025-08-07"`

  - `"context-management-2025-06-27"`

  - `"model-context-window-exceeded-2025-08-26"`

  - `"fast-mode-2026-02-01"`

  - `"output-300k-2026-03-24"`

  - `"user-profiles-2026-03-24"`

  - `"user-profiles-2026-08-18"`

  - `"user-profiles-2026-09-04"`

  - `"advisor-tool-2026-03-01"`

  - `"managed-agents-2026-04-01"`

  - `"dreaming-2026-04-21"`

  - `"thinking-token-count-2026-05-13"`

  - `"server-side-fallback-2026-06-01"`

  - `"server-side-fallback-2026-07-01"`

  - `"fallback-credit-2026-06-01"`

  - `"fallback-credit-2026-07-01"`

  - `"agent-memory-2026-07-22"`

  - `"mid-conversation-tool-changes-2026-07-01"`

  - `"compact-2026-01-12"`

  - `"computer-use-2025-11-24"`

  - `"mcp-tunnels-2026-06-22"`

  - `"structured-outputs-2025-11-13"`

  - `"task-budgets-2026-03-13"`

  - `"thinking-display-updates-2026-08-18"`

  - `"mid-conversation-output-config-2026-07-01"`

  - `"thinking-binding-controls-2026-08-01"`

  - `"mid-conversation-system-clear-at-2026-08-21"`

  - `"compact-2026-09-04"`

  - `"inline-tools-2026-09-15"`

  - `"mcp-client-2026-09-15"`

  - `"ce-plugins-2026-09-01"`

  - `"spend-limit-reads-2026-09-26"`

  - `"telemetry-destinations-2026-08-11"`

  - `"webhooks-2026-10-07"`

  - `"admin-user-sign-out-2026-10-08"`

  - `"message-threads-2026-08-12"`

  - `"analytics-usage-cost-2026-08-24"`

  - `"experimental-claude-tag-2026-10-21"`

  - `"admin-ip-allowlist-2026-10-22"`

  - `"ce-claude-code-managed-settings-2026-10-06"`

  - `"ce-connectors-2026-09-16"`

  - `"ce-project-tags-2026-10-09"`

  - `"efs-2026-10-01"`

  - `"google-managed-data-controls-2026-09-01"`

  - `"mcp-client-2026-11-21"`

  - `"platform-efs-attestation-2026-11-05"`

  - `"resumption-2026-10-08"`

  - `"thinking-display-titles-2026-12-01"`

  - `"user-profiles-billing-2026-10-01"`

#### Body parameters

- `installation_preference: BetaPluginInstallationPreference`

  The installation setting the target is to hold for this Plugin: one of `required`, `auto_install`, `available`, `not_available`.

  - `"auto_install"`

  - `"available"`

  - `"not_available"`

  - `"required"`

#### Returns

- `BetaPluginInstallationSetting object`

  The installation setting an organization-owned Plugin holds for one
  target. It has no ID of its own: it is addressed by the Plugin's ID and the
  target.

  - `type: "plugin_installation_setting"`

    Always `plugin_installation_setting`.

    default: plugin_installation_setting

  - `created_at: string`

    When the target was first given a setting for this Plugin.

    format: date-time

  - `installation_preference: BetaPluginInstallationPreference`

    The setting the target holds for this Plugin. One of `required`, `auto_install`, `available`, `not_available`; a value this API does not yet name is returned as stored.

    - `"auto_install"`

    - `"available"`

    - `"not_available"`

    - `"required"`

  - `plugin_id: string`

    The Plugin's ID.

  - `target: BetaPluginInstallationTarget`

    Whose setting this is: `organization` (the Plugin's own organization-wide setting) or `rbac_group` (one RBAC Group's own setting).

    - `BetaPluginTargetOrganization object`

      - `type: "organization"`

        Every member of the organization.

        default: organization

    - `BetaPluginTargetRBACGroup object`

      - `type: "rbac_group"`

        An RBAC Group.

        default: rbac_group

      - `rbac_group_id: string`

        The RBAC Group's ID.

  - `updated_at: string`

    When the target's setting last changed.

    format: date-time

#### Errors

Any method can also return the general [HTTP errors](https://platform.claude.com/docs/en/api/errors?sdk=http).

Each code below is the value of `error.details.error_code` in the response body.

- `sandbox_egress_restricted` (HTTP status 403)

  The request came from a Claude sandbox with restricted network access, which is not allowed to make this request. Send it from outside the sandbox, or from a sandbox with unrestricted network access.
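A script can branch on `error.details.error_code` to tell this case apart from a general HTTP error. A minimal sketch: the helper name `explain_error` and its messages are hypothetical, and it assumes `error_code` appears at most once in the body.

```bash
# Hypothetical helper: read an error response body on stdin and describe it.
explain_error() {
  # Assumption: error_code appears at most once, under error.details.
  error_code=$(sed -n 's/.*"error_code" *: *"\([^"]*\)".*/\1/p')
  case $error_code in
    sandbox_egress_restricted) echo 'resend from outside the restricted sandbox' ;;
    '') echo 'general HTTP error' ;;
    *) echo "unrecognized error_code: $error_code" ;;
  esac
}
```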

#### Example

```bash
curl https://api.anthropic.com/v1/organizations/plugins/$PLUGIN_ID/installation_settings/$TARGET \
    -H 'Content-Type: application/json' \
    -H 'anthropic-version: 2026-10-21' \
    -H "Authorization: Bearer $ANTHROPIC_API_KEY" \
    -d '{
          "installation_preference": "required"
        }'
```

##### Response (200)

```json
{
  "created_at": "2026-03-14T09:26:53.589793Z",
  "installation_preference": "auto_install",
  "plugin_id": "plugin_01JyHfbRkZvD1gW7oTqXc3Ne",
  "target": {
    "type": "organization"
  },
  "type": "plugin_installation_setting",
  "updated_at": "2026-03-14T09:26:53.589793Z"
}
```

### Remove Plugin Installation Setting

**DELETE** `/v1/organizations/plugins/{plugin_id}/installation_settings/{target}`

Remove an organization-owned Plugin's own installation setting for the whole
organization or for one RBAC Group.

Removing the `organization` target returns the Plugin to its marketplace's default
installation setting and leaves the groups' settings in place. Removing a group's
setting makes the group's members fall back to the Plugin's organization-wide setting
or to the settings of their other groups.

The request returns 404 for a member-owned Plugin and for a target that holds no setting
of its own. A Plugin that already inherits its marketplace's default holds no
`organization` setting.
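This inheritance can be checked before or after a removal: use the Plugin's own `organization` setting if it has one, otherwise its marketplace's default. In this sketch, `api_get` and `effective_org_setting` are hypothetical helpers and the key can read both endpoints. The settings list filtered to `target_type=organization` is empty for a Plugin that inherits, and the marketplace response includes `default_installation_preference`.

```bash
# Hypothetical helper: GET a path under /v1/organizations.
api_get() {
  curl -fsS "https://api.anthropic.com/v1/organizations/$1" \
    -H 'anthropic-version: 2026-10-21' \
    -H "Authorization: Bearer $ANTHROPIC_API_KEY"
}

# Hypothetical helper: print the organization-wide setting in effect for a Plugin.
effective_org_setting() {
  plugin_id=$1 marketplace_id=$2
  # The organization setting is absent while the Plugin inherits its marketplace's default.
  body=$(api_get "plugins/$plugin_id/installation_settings?target_type=organization") || return 1
  own=$(printf '%s\n' "$body" | sed -n 's/.*"installation_preference" *: *"\([^"]*\)".*/\1/p')
  if [ -n "$own" ]; then
    printf '%s\n' "$own"
    return 0
  fi
  # No setting of its own: fall back to the marketplace's default.
  # The marketplace response includes default_installation_preference.
  body=$(api_get "plugin_marketplaces/$marketplace_id") || return 1
  printf '%s\n' "$body" | sed -n 's/.*"default_installation_preference" *: *"\([^"]*\)".*/\1/p'
}
```

The result covers the organization-wide setting only; RBAC Group settings are not taken into account.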

A removal counts as one of the Plugin's installation-setting writes: send all of those
writes one at a time. If several arrive for the same Plugin at the same time, the server
handles them one after another and can answer some of them with `503` and
`x-should-retry: true` instead of applying them; wait a second or two and send the
removal again. A `404` on the repeat means the setting is already gone.
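A minimal sketch of a removal that retries and treats a `404` on a repeat, but not on the first attempt, as success. The helper name `remove_installation_setting`, the five-attempt cap, and the two-second wait are assumptions.

```bash
# Hypothetical helper: remove one setting; returns 0 once the setting is gone.
remove_installation_setting() {
  plugin_id=$1 target=$2
  headers=$(mktemp)
  result=1
  for attempt in 1 2 3 4 5; do # Assumption: give up after five attempts.
    code=$(curl -sS -X DELETE -D "$headers" -o /dev/null -w '%{http_code}' \
      "https://api.anthropic.com/v1/organizations/plugins/$plugin_id/installation_settings/$target" \
      -H 'anthropic-version: 2026-10-21' \
      -H "Authorization: Bearer $ANTHROPIC_API_KEY") || code=000
    if [ "$code" = 200 ]; then
      result=0
      break
    fi
    # A 404 on a repeat means the setting is already gone.
    if [ "$code" = 404 ] && [ "$attempt" -gt 1 ]; then
      result=0
      break
    fi
    # Stop on any other response that is not a retryable 503.
    if [ "$code" != 503 ] || ! grep -qi '^x-should-retry: *true' "$headers"; then
      break
    fi
    sleep 2 # Assumption: a fixed two-second wait.
  done
  rm -f "$headers"
  return "$result"
}
```

A first-attempt `404` is left as a failure because it can also mean the Plugin is member-owned.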

**Accepted credentials:** an Admin API key with the `write:plugins` scope.

**Rate limit:** 60 requests per minute per organization, shared by all Plugins API requests that create, change, or delete something.

The `anthropic-beta: ce-plugins-2026-09-01` header is accepted but not required. A request without it must send `anthropic-version`. The Plugins API is available to Claude Enterprise organizations only. It is not available to Claude Platform (Claude Console) organizations, or to organizations with HIPAA readiness enabled.

#### Path parameters

- `plugin_id: string`

  ID of the Plugin (prefixed `plugin_`).

- `target: string`

  The target whose own setting is removed: the literal `organization` for the Plugin's organization-wide setting, or an RBAC Group's ID (prefixed `rbac_group_`) for that group's own setting. Removing the `organization` setting returns the Plugin to its marketplace's default.

#### Headers

- `"anthropic-version": optional string`

  The version of the Claude API you want to use.

  Read more about versioning and our version history [here](https://platform.claude.com/docs/en/api/versioning?sdk=http).

- `"anthropic-beta": optional array of AnthropicBeta`

  Optional header to specify the beta version(s) you want to use.

  - `string`

  - `"computer-use-2024-10-22"`

  - `"computer-use-2025-01-24"`

  - `"output-128k-2025-02-19"`

  - `"mcp-client-2025-04-04"`

  - `"mcp-client-2025-11-20"`

  - `"dev-full-thinking-2025-05-14"`

  - `"interleaved-thinking-2025-05-14"`

  - `"code-execution-2025-05-22"`

  - `"context-1m-2025-08-07"`

  - `"context-management-2025-06-27"`

  - `"model-context-window-exceeded-2025-08-26"`

  - `"fast-mode-2026-02-01"`

  - `"output-300k-2026-03-24"`

  - `"user-profiles-2026-03-24"`

  - `"user-profiles-2026-08-18"`

  - `"user-profiles-2026-09-04"`

  - `"advisor-tool-2026-03-01"`

  - `"managed-agents-2026-04-01"`

  - `"dreaming-2026-04-21"`

  - `"thinking-token-count-2026-05-13"`

  - `"server-side-fallback-2026-06-01"`

  - `"server-side-fallback-2026-07-01"`

  - `"fallback-credit-2026-06-01"`

  - `"fallback-credit-2026-07-01"`

  - `"agent-memory-2026-07-22"`

  - `"mid-conversation-tool-changes-2026-07-01"`

  - `"compact-2026-01-12"`

  - `"computer-use-2025-11-24"`

  - `"mcp-tunnels-2026-06-22"`

  - `"structured-outputs-2025-11-13"`

  - `"task-budgets-2026-03-13"`

  - `"thinking-display-updates-2026-08-18"`

  - `"mid-conversation-output-config-2026-07-01"`

  - `"thinking-binding-controls-2026-08-01"`

  - `"mid-conversation-system-clear-at-2026-08-21"`

  - `"compact-2026-09-04"`

  - `"inline-tools-2026-09-15"`

  - `"mcp-client-2026-09-15"`

  - `"ce-plugins-2026-09-01"`

  - `"spend-limit-reads-2026-09-26"`

  - `"telemetry-destinations-2026-08-11"`

  - `"webhooks-2026-10-07"`

  - `"admin-user-sign-out-2026-10-08"`

  - `"message-threads-2026-08-12"`

  - `"analytics-usage-cost-2026-08-24"`

  - `"experimental-claude-tag-2026-10-21"`

  - `"admin-ip-allowlist-2026-10-22"`

  - `"ce-claude-code-managed-settings-2026-10-06"`

  - `"ce-connectors-2026-09-16"`

  - `"ce-project-tags-2026-10-09"`

  - `"efs-2026-10-01"`

  - `"google-managed-data-controls-2026-09-01"`

  - `"mcp-client-2026-11-21"`

  - `"platform-efs-attestation-2026-11-05"`

  - `"resumption-2026-10-08"`

  - `"thinking-display-titles-2026-12-01"`

  - `"user-profiles-billing-2026-10-01"`

#### Returns

- `BetaDeletedPluginInstallationSetting object`

  Confirmation that one target's installation setting was removed, naming
  the Plugin and the target in place of an ID.

  - `type: "plugin_installation_setting_deleted"`

    Always `plugin_installation_setting_deleted`.

    default: plugin_installation_setting_deleted

  - `plugin_id: string`

    The Plugin's ID.

  - `target: BetaPluginInstallationTarget`

    Whose setting was removed.

    - `BetaPluginTargetOrganization object`

      - `type: "organization"`

        Every member of the organization.

        default: organization

    - `BetaPluginTargetRBACGroup object`

      - `type: "rbac_group"`

        An RBAC Group.

        default: rbac_group

      - `rbac_group_id: string`

        The RBAC Group's ID.

#### Errors

Any method can also return the general [HTTP errors](https://platform.claude.com/docs/en/api/errors?sdk=http).

Each code below is the value of `error.details.error_code` in the response body.

- `sandbox_egress_restricted` (HTTP status 403)

  The request came from a Claude sandbox with restricted network access, which is not allowed to make this request. Send it from outside the sandbox, or from a sandbox with unrestricted network access.

#### Example

```bash
curl https://api.anthropic.com/v1/organizations/plugins/$PLUGIN_ID/installation_settings/$TARGET \
    -X DELETE \
    -H 'anthropic-version: 2026-10-21' \
    -H "Authorization: Bearer $ANTHROPIC_API_KEY"
```

##### Response (200)

```json
{
  "plugin_id": "plugin_01JyHfbRkZvD1gW7oTqXc3Ne",
  "target": {
    "type": "organization"
  },
  "type": "plugin_installation_setting_deleted"
}
```

## Organization › Plugins › Shares

### List Plugin Shares

**GET** `/v1/organizations/plugins/{plugin_id}/shares`

List the shares the owner of a member-owned Plugin has given, most recently granted
first. A share goes to every member of the organization, to an RBAC Group, or to one
member.

Shares are read-only in this API: members give and withdraw them in claude.ai. The
Plugin's `owner` gave each share listed. An organization-owned Plugin has installation
settings instead of shares, so this path returns 404 for one.

**Accepted credentials:** an Admin API key with the `read:plugins` or `read:org_audit` scope, or a Compliance Access Key with the `read:compliance_org_data` scope. The `read:compliance_org_data` scope is accepted only while the Compliance API is enabled.

**Rate limit:** 300 requests per minute for the organization the key was created in (the parent organization, if the key has no organization of its own), shared by all Plugins API `GET` and validation requests.

The `anthropic-beta: ce-plugins-2026-09-01` header is accepted but not required. A request without it must send `anthropic-version`. The Plugins API is available to Claude Enterprise organizations only. It is not available to Claude Platform (Claude Console) organizations, or to organizations with HIPAA readiness enabled.

#### Path parameters

- `plugin_id: string`

  ID of the Plugin (prefixed `plugin_`).

#### Query parameters

- `limit: optional number`

  Number of items to return per page.

  Defaults to `20`. Ranges from `1` to `100`.

  default: 20, minimum: 1, maximum: 100

- `organization_id: optional string`

  The child organization to read instead of the organization the key was created in, given as the organization's UUID or its `org_`-prefixed ID. Only a `read:org_audit` or `read:compliance_org_data` key created for all of a parent organization's linked organizations can name a child of that parent.

  A value in neither form returns a 400. An organization that is not a child of the key's parent, or where the Plugins API is not available, returns a 404.

  Any other key may pass only its own organization's ID; any other organization returns a 404. A key with no organization of its own must always pass `organization_id`.

- `page: optional string`

  Optionally set to the `next_page` token from the previous response.

  maxLength: 2048

- `target_type: optional "organization" or "organization_member" or "rbac_group"`

  Return only shares with this kind of target: `organization` (every member), `rbac_group` (one RBAC Group), or `organization_member` (one member).

  - `"organization"`

  - `"organization_member"`

  - `"rbac_group"`

#### Headers

- `"anthropic-version": optional string`

  The version of the Claude API you want to use.

  Read more about versioning and our version history [here](https://platform.claude.com/docs/en/api/versioning?sdk=http).

- `"anthropic-beta": optional array of AnthropicBeta`

  Optional header to specify the beta version(s) you want to use.

  - `string`

  - `"computer-use-2024-10-22"`

  - `"computer-use-2025-01-24"`

  - `"output-128k-2025-02-19"`

  - `"mcp-client-2025-04-04"`

  - `"mcp-client-2025-11-20"`

  - `"dev-full-thinking-2025-05-14"`

  - `"interleaved-thinking-2025-05-14"`

  - `"code-execution-2025-05-22"`

  - `"context-1m-2025-08-07"`

  - `"context-management-2025-06-27"`

  - `"model-context-window-exceeded-2025-08-26"`

  - `"fast-mode-2026-02-01"`

  - `"output-300k-2026-03-24"`

  - `"user-profiles-2026-03-24"`

  - `"user-profiles-2026-08-18"`

  - `"user-profiles-2026-09-04"`

  - `"advisor-tool-2026-03-01"`

  - `"managed-agents-2026-04-01"`

  - `"dreaming-2026-04-21"`

  - `"thinking-token-count-2026-05-13"`

  - `"server-side-fallback-2026-06-01"`

  - `"server-side-fallback-2026-07-01"`

  - `"fallback-credit-2026-06-01"`

  - `"fallback-credit-2026-07-01"`

  - `"agent-memory-2026-07-22"`

  - `"mid-conversation-tool-changes-2026-07-01"`

  - `"compact-2026-01-12"`

  - `"computer-use-2025-11-24"`

  - `"mcp-tunnels-2026-06-22"`

  - `"structured-outputs-2025-11-13"`

  - `"task-budgets-2026-03-13"`

  - `"thinking-display-updates-2026-08-18"`

  - `"mid-conversation-output-config-2026-07-01"`

  - `"thinking-binding-controls-2026-08-01"`

  - `"mid-conversation-system-clear-at-2026-08-21"`

  - `"compact-2026-09-04"`

  - `"inline-tools-2026-09-15"`

  - `"mcp-client-2026-09-15"`

  - `"ce-plugins-2026-09-01"`

  - `"spend-limit-reads-2026-09-26"`

  - `"telemetry-destinations-2026-08-11"`

  - `"webhooks-2026-10-07"`

  - `"admin-user-sign-out-2026-10-08"`

  - `"message-threads-2026-08-12"`

  - `"analytics-usage-cost-2026-08-24"`

  - `"experimental-claude-tag-2026-10-21"`

  - `"admin-ip-allowlist-2026-10-22"`

  - `"ce-claude-code-managed-settings-2026-10-06"`

  - `"ce-connectors-2026-09-16"`

  - `"ce-project-tags-2026-10-09"`

  - `"efs-2026-10-01"`

  - `"google-managed-data-controls-2026-09-01"`

  - `"mcp-client-2026-11-21"`

  - `"platform-efs-attestation-2026-11-05"`

  - `"resumption-2026-10-08"`

  - `"thinking-display-titles-2026-12-01"`

  - `"user-profiles-billing-2026-10-01"`

#### Returns

- `data: array of BetaPluginShare`

  - `type: "plugin_share"`

    Always `plugin_share`.

    default: plugin_share

  - `granted_at: string`

    When the share was given; a share whose role is later changed in claude.ai is re-granted and carries the time of that change.

    format: date-time

  - `plugin_id: string`

    The Plugin's ID.

  - `target: BetaPluginShareTarget`

    Who the Plugin is shared with: `organization` (every member), `rbac_group` (one RBAC Group), or `organization_member` (one member).

    - `BetaPluginTargetOrganization object`

      - `type: "organization"`

        Every member of the organization.

        default: organization

    - `BetaPluginTargetRBACGroup object`

      - `type: "rbac_group"`

        An RBAC Group.

        default: rbac_group

      - `rbac_group_id: string`

        The RBAC Group's ID.

    - `BetaPluginTargetOrganizationMember object`

      - `type: "organization_member"`

        One member of the organization.

        default: organization_member

      - `user_id: string`

        The member's User ID.

- `next_page: string or null`

  Token to provide as `page` in the subsequent request to retrieve the next page of data.

#### Example

```bash
curl https://api.anthropic.com/v1/organizations/plugins/$PLUGIN_ID/shares \
    -H 'anthropic-version: 2026-10-21' \
    -H "Authorization: Bearer $ANTHROPIC_API_KEY"
```

##### Response (200)

```json
{
  "data": [
    {
      "granted_at": "2026-03-14T09:26:53.589793Z",
      "plugin_id": "plugin_01JyHfbRkZvD1gW7oTqXc3Ne",
      "target": {
        "type": "organization"
      },
      "type": "plugin_share"
    }
  ],
  "next_page": "page_MjAyNi0wOS0xNlQxNDowNTowOVo"
}
```
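The `target_type` filter and `next_page` can be combined to list the members a Plugin is shared with directly. A minimal sketch: the helper name `list_shared_members` is hypothetical, and the text matching assumes IDs and tokens contain no commas or double quotes.

```bash
# Hypothetical helper: print the User ID of each member with a direct share.
list_shared_members() {
  plugin_id=$1
  page=''
  while :; do
    body=$(curl -fsS -G \
      "https://api.anthropic.com/v1/organizations/plugins/$plugin_id/shares" \
      -H 'anthropic-version: 2026-10-21' \
      -H "Authorization: Bearer $ANTHROPIC_API_KEY" \
      --data-urlencode 'target_type=organization_member' \
      --data-urlencode 'limit=100' \
      ${page:+--data-urlencode "page=$page"}) || return 1
    # Split on commas so each field is on its own line, then keep user_id values.
    # Assumption: IDs and tokens contain no commas or double quotes.
    printf '%s\n' "$body" | tr ',' '\n' | sed -n 's/.*"user_id" *: *"\([^"]*\)".*/\1/p'
    page=$(printf '%s\n' "$body" | sed -n 's/.*"next_page" *: *"\([^"]*\)".*/\1/p')
    [ -n "$page" ] || return 0
  done
}
```

Members who have access only through an `organization` or `rbac_group` share do not appear in this output.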

## Organization › Plugin Marketplaces

### List Plugin Marketplaces

**GET** `/v1/organizations/plugin_marketplaces`

List the plugin marketplaces that Plugins live in, newest first: the organization's own
marketplaces and its members' personal ones.

Plugin marketplaces are created, connected to a repository, and deleted in
claude.ai, not through this API. The organization's library marketplace is the
organization-owned `manual` marketplace that receives uploads when no marketplace is
named. It is created the first time something is put in it and is listed from then on.

**Accepted credentials:** an Admin API key with the `read:plugins` or `read:org_audit` scope, or a Compliance Access Key with the `read:compliance_org_data` scope. The `read:compliance_org_data` scope is accepted only while the Compliance API is enabled.

**Rate limit:** 300 requests per minute for the organization the key was created in (the parent organization, if the key has no organization of its own), shared by all Plugins API `GET` and validation requests.

The `anthropic-beta: ce-plugins-2026-09-01` header is accepted but not required. A request without it must send `anthropic-version`. The Plugins API is available to Claude Enterprise organizations only. It is not available to Claude Platform (Claude Console) organizations, or to organizations with HIPAA readiness enabled.

#### Query parameters

- `limit: optional number`

  Number of items to return per page.

  Defaults to `20`. Ranges from `1` to `1000`.

  default: 20, minimum: 1, maximum: 1000

- `organization_id: optional string`

  The child organization to read instead of the organization the key was created in, given as the organization's UUID or its `org_`-prefixed ID. Only a `read:org_audit` or `read:compliance_org_data` key created for all of a parent organization's linked organizations can name a child of that parent.

  A value in neither form returns a 400. An organization that is not a child of the key's parent, or where the Plugins API is not available, returns a 404.

  Any other key may pass only its own organization's ID; any other organization returns a 404. A key with no organization of its own must always pass `organization_id`.

- `owner_type: optional BetaPluginOwnerType`

  Return only plugin marketplaces with this kind of owner: `organization` for the organization's plugin marketplaces, `user` for members' personal plugin marketplaces.

  - `"organization"`

  - `"user"`

- `page: optional string`

  Optionally set to the `next_page` token from the previous response.

  maxLength: 2048

- `source: optional BetaPluginMarketplaceSource`

  Return only plugin marketplaces with this `source`: `manual` for those whose Plugins are uploaded; `github`, `gitlab`, or `public_git` for those synchronized from a Git repository. `directory` (Anthropic's catalog) is never listed here.

  - `"directory"`

  - `"github"`

  - `"gitlab"`

  - `"manual"`

  - `"public_git"`

#### Headers

- `"anthropic-version": optional string`

  The version of the Claude API you want to use.

  Read more about versioning and our version history [here](https://platform.claude.com/docs/en/api/versioning?sdk=http).

- `"anthropic-beta": optional array of AnthropicBeta`

  Optional header to specify the beta version(s) you want to use.

  - `string`

  - `"computer-use-2024-10-22"`

  - `"computer-use-2025-01-24"`

  - `"output-128k-2025-02-19"`

  - `"mcp-client-2025-04-04"`

  - `"mcp-client-2025-11-20"`

  - `"dev-full-thinking-2025-05-14"`

  - `"interleaved-thinking-2025-05-14"`

  - `"code-execution-2025-05-22"`

  - `"context-1m-2025-08-07"`

  - `"context-management-2025-06-27"`

  - `"model-context-window-exceeded-2025-08-26"`

  - `"fast-mode-2026-02-01"`

  - `"output-300k-2026-03-24"`

  - `"user-profiles-2026-03-24"`

  - `"user-profiles-2026-08-18"`

  - `"user-profiles-2026-09-04"`

  - `"advisor-tool-2026-03-01"`

  - `"managed-agents-2026-04-01"`

  - `"dreaming-2026-04-21"`

  - `"thinking-token-count-2026-05-13"`

  - `"server-side-fallback-2026-06-01"`

  - `"server-side-fallback-2026-07-01"`

  - `"fallback-credit-2026-06-01"`

  - `"fallback-credit-2026-07-01"`

  - `"agent-memory-2026-07-22"`

  - `"mid-conversation-tool-changes-2026-07-01"`

  - `"compact-2026-01-12"`

  - `"computer-use-2025-11-24"`

  - `"mcp-tunnels-2026-06-22"`

  - `"structured-outputs-2025-11-13"`

  - `"task-budgets-2026-03-13"`

  - `"thinking-display-updates-2026-08-18"`

  - `"mid-conversation-output-config-2026-07-01"`

  - `"thinking-binding-controls-2026-08-01"`

  - `"mid-conversation-system-clear-at-2026-08-21"`

  - `"compact-2026-09-04"`

  - `"inline-tools-2026-09-15"`

  - `"mcp-client-2026-09-15"`

  - `"ce-plugins-2026-09-01"`

  - `"spend-limit-reads-2026-09-26"`

  - `"telemetry-destinations-2026-08-11"`

  - `"webhooks-2026-10-07"`

  - `"admin-user-sign-out-2026-10-08"`

  - `"message-threads-2026-08-12"`

  - `"analytics-usage-cost-2026-08-24"`

  - `"experimental-claude-tag-2026-10-21"`

  - `"admin-ip-allowlist-2026-10-22"`

  - `"ce-claude-code-managed-settings-2026-10-06"`

  - `"ce-connectors-2026-09-16"`

  - `"ce-project-tags-2026-10-09"`

  - `"efs-2026-10-01"`

  - `"google-managed-data-controls-2026-09-01"`

  - `"mcp-client-2026-11-21"`

  - `"platform-efs-attestation-2026-11-05"`

  - `"resumption-2026-10-08"`

  - `"thinking-display-titles-2026-12-01"`

  - `"user-profiles-billing-2026-10-01"`

#### Returns

- `data: array of BetaPluginMarketplace`

  - `type: "plugin_marketplace"`

    Always `plugin_marketplace`.

    default: plugin_marketplace

  - `id: string`

    The plugin marketplace's ID, prefixed `marketplace_`.

  - `created_at: string`

    When the plugin marketplace was created, in RFC 3339 format.

    format: date-time

  - `default_installation_preference: BetaPluginInstallationPreference or null`

    For an organization plugin marketplace, the organization-wide setting inherited by every Plugin in it that has no setting of its own. Null for a member's personal plugin marketplace. One of `required`, `auto_install`, `available`, `not_available`; a value this API does not yet name is returned as stored.

    - `"auto_install"`

    - `"available"`

    - `"not_available"`

    - `"required"`

  - `last_sync_ended_at: string or null`

    When the most recently finished synchronization attempt ended, whatever its outcome, in RFC 3339 format. For a repository plugin marketplace on which no synchronization has run yet, this is when it was created. Null for a plugin marketplace that is not synchronized from a repository.

    format: date-time

  - `last_sync_read_sha: string or null`

    The commit read by the last synchronization attempt that reached the repository, whether or not its content was then accepted (see `sync_status`). An attempt that ends in `failed_auth` or `failed_transient` leaves it unchanged. Null until an attempt has first read the repository, and for a plugin marketplace that is not synchronized from a repository.

  - `name: string`

    The plugin marketplace's name, fixed for its lifetime.

  - `owner: BetaPluginOwner`

    The organization, or the member whose personal plugin marketplace it is.

    - `BetaPluginOwnerOrganization object`

      - `type: "organization"`

        The Plugin lives in a plugin marketplace the organization owns.

        default: organization

    - `BetaPluginOwnerUser object`

      - `type: "user"`

        The Plugin lives in one member's personal plugin marketplace.

        default: user

      - `user_id: string`

        The member's User ID.

  - `source: BetaPluginMarketplaceSource`

    Where the plugin marketplace's Plugins come from: `manual` when they are uploaded; `github`, `gitlab`, or `public_git` when they are synchronized from the Git repository the owner connected (such a marketplace accepts no uploads). `directory` is Anthropic's own catalog, which this API does not list. A value this API does not yet name is returned as stored.

    - `"directory"`

    - `"github"`

    - `"gitlab"`

    - `"manual"`

    - `"public_git"`

  - `sync_status: "failed_auth" or "failed_content" or "failed_limits" or 3 more or null`

    Outcome of the plugin marketplace's most recent synchronization: one of `success`, `in_progress`, `failed_content`, `failed_transient`, `failed_auth`, `failed_limits`; a value this API does not yet name is returned as stored. Null until a synchronization is first attempted, and therefore always null for a `manual` plugin marketplace.

    - `"failed_auth"`

    - `"failed_content"`

    - `"failed_limits"`

    - `"failed_transient"`

    - `"in_progress"`

    - `"success"`

- `next_page: string or null`

  Token to provide as `page` in the subsequent request to retrieve the next page of data.

#### Example

```bash
curl https://api.anthropic.com/v1/organizations/plugin_marketplaces \
    -H 'anthropic-version: 2026-10-21' \
    -H "Authorization: Bearer $ANTHROPIC_API_KEY"
```

##### Response (200)

```json
{
  "data": [
    {
      "id": "marketplace_01HxQ3v9KpZ2mTn8RwLc4Ys7",
      "created_at": "2026-03-14T09:26:53.589793Z",
      "default_installation_preference": "auto_install",
      "last_sync_ended_at": "2026-03-14T09:26:53.589793Z",
      "last_sync_read_sha": "9fceb02d0ae598e95dc970b74767f19372d61af8",
      "name": "engineering-tools",
      "owner": {
        "type": "organization"
      },
      "source": "directory",
      "sync_status": "success",
      "type": "plugin_marketplace"
    }
  ],
  "next_page": "page_MjAyNi0wOS0xNlQxNDowNTowOVo"
}
```
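A minimal sketch of reading every page by feeding `next_page` back as `page`. It assumes `page` is a query parameter and that a null `next_page` marks the last page. The function name `list_all_marketplaces` is hypothetical, and the `sed` extraction stands in for a real JSON parser.

```bash
# Hypothetical helper: print each page of plugin marketplaces as raw JSON.
# Assumptions: `page` is a query parameter; a null next_page ends the listing.
list_all_marketplaces() {
  local url='https://api.anthropic.com/v1/organizations/plugin_marketplaces'
  local page='' body
  while :; do
    # -G moves --data-urlencode values into the query string.
    # The page argument is added only once a token exists.
    body=$(curl -sS --fail -G "$url" ${page:+--data-urlencode "page=$page"} \
      -H 'anthropic-version: 2026-10-21' \
      -H "Authorization: Bearer $ANTHROPIC_API_KEY") || return 1
    printf '%s\n' "$body"
    # Matches only a quoted token, so a JSON null yields an empty string.
    page=$(printf '%s\n' "$body" | sed -n 's/.*"next_page": *"\([^"]*\)".*/\1/p')
    [ -n "$page" ] || break
  done
}
```

For example, `list_all_marketplaces > marketplaces.json` writes one JSON document per page.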

### Get Plugin Marketplace

**GET** `/v1/organizations/plugin_marketplaces/{marketplace_id}`

Retrieve a plugin marketplace by ID.

**Accepted credentials:** an Admin API key with the `read:plugins` or `read:org_audit` scope, or a Compliance Access Key with the `read:compliance_org_data` scope. The `read:compliance_org_data` scope is accepted only while the Compliance API is enabled.

**Rate limit:** 300 requests per minute for the organization the key was created in (the parent organization, if the key has no organization of its own), shared by all Plugins API `GET` and validation requests.

The `anthropic-beta: ce-plugins-2026-09-01` header is accepted but not required. A request without it must send `anthropic-version`. The Plugins API is available to Claude Enterprise organizations only. It is not available to Claude Platform (Claude Console) organizations, or to organizations with HIPAA readiness enabled.

#### Path parameters

- `marketplace_id: string`

  ID of the plugin marketplace (prefixed `marketplace_`).

#### Query parameters

- `organization_id: optional string`

  The child organization to read instead of the organization the key was created in, given as the organization's UUID or its `org_`-prefixed ID. Naming a child organization requires a `read:org_audit` or `read:compliance_org_data` key created for all of a parent organization's linked organizations. A value that is neither a UUID nor an `org_`-prefixed ID returns a 400. An organization that is not a child of the key's parent, or where the Plugins API is not available, returns a 404. Any other key may pass only its own organization's ID; another organization returns a 404. A key with no organization of its own must always pass `organization_id`.
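A minimal sketch of reading a marketplace in a child organization, assuming `ANTHROPIC_API_KEY` holds a key created for all of the parent's linked organizations. The function name `get_child_marketplace` is hypothetical, and the local pattern check only approximates the format rule above.

```bash
# Hypothetical helper: read marketplace $1 from child organization $2.
get_child_marketplace() {
  local marketplace_id=$1 org_id=$2
  # Assumption: this pattern approximates "UUID or org_-prefixed ID".
  local hex='[0-9a-fA-F]'
  if ! printf '%s\n' "$org_id" |
    grep -Eq "^(org_.+|$hex{8}(-$hex{4}){3}-$hex{12})\$"; then
    echo "organization_id must be a UUID or start with org_" >&2
    return 1
  fi
  # -G sends organization_id as a query parameter on the GET request.
  curl -sS --fail -G \
    "https://api.anthropic.com/v1/organizations/plugin_marketplaces/$marketplace_id" \
    --data-urlencode "organization_id=$org_id" \
    -H 'anthropic-version: 2026-10-21' \
    -H "Authorization: Bearer $ANTHROPIC_API_KEY"
}
```

The check avoids a request that would return a 400; only the server can tell whether the organization is a child of the key's parent.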

#### Headers

- `"anthropic-version": optional string`

  The version of the Claude API you want to use.

  Read more about versioning and our version history [here](https://platform.claude.com/docs/en/api/versioning?sdk=http).

- `"anthropic-beta": optional array of AnthropicBeta`

  Optional header to specify the beta version(s) you want to use.

  - `string`

  - `"computer-use-2024-10-22"`

  - `"computer-use-2025-01-24"`

  - `"output-128k-2025-02-19"`

  - `"mcp-client-2025-04-04"`

  - `"mcp-client-2025-11-20"`

  - `"dev-full-thinking-2025-05-14"`

  - `"interleaved-thinking-2025-05-14"`

  - `"code-execution-2025-05-22"`

  - `"context-1m-2025-08-07"`

  - `"context-management-2025-06-27"`

  - `"model-context-window-exceeded-2025-08-26"`

  - `"fast-mode-2026-02-01"`

  - `"output-300k-2026-03-24"`

  - `"user-profiles-2026-03-24"`

  - `"user-profiles-2026-08-18"`

  - `"user-profiles-2026-09-04"`

  - `"advisor-tool-2026-03-01"`

  - `"managed-agents-2026-04-01"`

  - `"dreaming-2026-04-21"`

  - `"thinking-token-count-2026-05-13"`

  - `"server-side-fallback-2026-06-01"`

  - `"server-side-fallback-2026-07-01"`

  - `"fallback-credit-2026-06-01"`

  - `"fallback-credit-2026-07-01"`

  - `"agent-memory-2026-07-22"`

  - `"mid-conversation-tool-changes-2026-07-01"`

  - `"compact-2026-01-12"`

  - `"computer-use-2025-11-24"`

  - `"mcp-tunnels-2026-06-22"`

  - `"structured-outputs-2025-11-13"`

  - `"task-budgets-2026-03-13"`

  - `"thinking-display-updates-2026-08-18"`

  - `"mid-conversation-output-config-2026-07-01"`

  - `"thinking-binding-controls-2026-08-01"`

  - `"mid-conversation-system-clear-at-2026-08-21"`

  - `"compact-2026-09-04"`

  - `"inline-tools-2026-09-15"`

  - `"mcp-client-2026-09-15"`

  - `"ce-plugins-2026-09-01"`

  - `"spend-limit-reads-2026-09-26"`

  - `"telemetry-destinations-2026-08-11"`

  - `"webhooks-2026-10-07"`

  - `"admin-user-sign-out-2026-10-08"`

  - `"message-threads-2026-08-12"`

  - `"analytics-usage-cost-2026-08-24"`

  - `"experimental-claude-tag-2026-10-21"`

  - `"admin-ip-allowlist-2026-10-22"`

  - `"ce-claude-code-managed-settings-2026-10-06"`

  - `"ce-connectors-2026-09-16"`

  - `"ce-project-tags-2026-10-09"`

  - `"efs-2026-10-01"`

  - `"google-managed-data-controls-2026-09-01"`

  - `"mcp-client-2026-11-21"`

  - `"platform-efs-attestation-2026-11-05"`

  - `"resumption-2026-10-08"`

  - `"thinking-display-titles-2026-12-01"`

  - `"user-profiles-billing-2026-10-01"`

#### Returns

- `BetaPluginMarketplace object`

  - `type: "plugin_marketplace"`

    Always `plugin_marketplace`.

    default: plugin_marketplace

  - `id: string`

    The plugin marketplace's ID, prefixed `marketplace_`.

  - `created_at: string`

    When the plugin marketplace was created, in RFC 3339 format.

    format: date-time

  - `default_installation_preference: BetaPluginInstallationPreference or null`

    For an organization plugin marketplace, the organization-wide setting applied to every Plugin in it that has no setting of its own. Null for a member's personal plugin marketplace. One of `required`, `auto_install`, `available`, or `not_available`; a value this API does not yet name is returned as stored.

    - `"auto_install"`

    - `"available"`

    - `"not_available"`

    - `"required"`

  - `last_sync_ended_at: string or null`

    When the most recently finished synchronization attempt ended, whatever its outcome, in RFC 3339 format. For a repository plugin marketplace on which no synchronization has run yet, this is its creation time. Null for a plugin marketplace that is not synchronized from a repository.

    format: date-time

  - `last_sync_read_sha: string or null`

    The commit read by the last synchronization attempt that reached the repository, whether or not its content was then accepted (see `sync_status`). An attempt that ends in `failed_auth` or `failed_transient` leaves this value unchanged. Null until an attempt first reads the repository, and always null for a plugin marketplace that is not synchronized from a repository.

  - `name: string`

    The plugin marketplace's name, fixed for its lifetime.

  - `owner: BetaPluginOwner`

    The organization, or the member whose personal plugin marketplace it is.

    - `BetaPluginOwnerOrganization object`

      - `type: "organization"`

        The Plugin lives in a plugin marketplace the organization owns.

        default: organization

    - `BetaPluginOwnerUser object`

      - `type: "user"`

        The Plugin lives in one member's personal plugin marketplace.

        default: user

      - `user_id: string`

        The member's User ID.

  - `source: BetaPluginMarketplaceSource`

    Where the plugin marketplace's Plugins come from: `manual` when they are uploaded; `github`, `gitlab`, or `public_git` when they are synchronized from the Git repository the owner connected (nothing can be uploaded in that case); `directory` for Anthropic's own catalog, which this API does not list. A value this API does not yet name is returned as stored.

    - `"directory"`

    - `"github"`

    - `"gitlab"`

    - `"manual"`

    - `"public_git"`

  - `sync_status: "failed_auth" or "failed_content" or "failed_limits" or 3 more or null`

    Outcome of the plugin marketplace's most recent synchronization: one of `success`, `in_progress`, `failed_content`, `failed_transient`, `failed_auth`, or `failed_limits`. A value this API does not yet name is returned as stored. Null until a synchronization is first attempted, and therefore always null for a `manual` plugin marketplace.

    - `"failed_auth"`

    - `"failed_content"`

    - `"failed_limits"`

    - `"failed_transient"`

    - `"in_progress"`

    - `"success"`
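Because `sync_status` can be null or a value this API does not yet name, client code needs a branch for both. A minimal sketch follows; the function name `describe_sync_status` is hypothetical, and the suggested follow-ups are assumptions inferred from the status names.

```bash
# Hypothetical helper: map a sync_status value to a suggested follow-up.
# Assumption: the follow-ups are inferred from the status names only.
describe_sync_status() {
  case "$1" in
    success)          echo "up to date" ;;
    in_progress)      echo "check again later" ;;
    failed_transient) echo "check again later" ;;
    failed_auth)      echo "review repository access" ;;
    failed_content)   echo "review marketplace content" ;;
    failed_limits)    echo "review marketplace limits" ;;
    null | '')        echo "never synchronized" ;;   # always the case for manual
    *)                echo "unrecognized status: $1" ;;  # returned as stored
  esac
}
```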

#### Example

```bash
curl https://api.anthropic.com/v1/organizations/plugin_marketplaces/$MARKETPLACE_ID \
    -H 'anthropic-version: 2026-10-21' \
    -H "Authorization: Bearer $ANTHROPIC_API_KEY"
```

##### Response (200)

```json
{
  "id": "marketplace_01HxQ3v9KpZ2mTn8RwLc4Ys7",
  "created_at": "2026-03-14T09:26:53.589793Z",
  "default_installation_preference": "auto_install",
  "last_sync_ended_at": "2026-03-14T09:26:53.589793Z",
  "last_sync_read_sha": "9fceb02d0ae598e95dc970b74767f19372d61af8",
  "name": "engineering-tools",
  "owner": {
    "type": "organization"
  },
  "source": "directory",
  "sync_status": "success",
  "type": "plugin_marketplace"
}
```

### Update Plugin Marketplace

**POST** `/v1/organizations/plugin_marketplaces/{marketplace_id}`

Set the default installation preference of one of the organization's own plugin
marketplaces. Every Plugin in it without a setting of its own gets this default as
its organization-wide setting, including Plugins added later.

Pass the value as `default_installation_preference`. A member's personal marketplace
cannot be updated here; such a request returns a 403.

**Accepted credentials:** an Admin API key with the `write:plugins` scope.

**Rate limit:** 60 requests per minute per organization, shared by all Plugins API requests that create, change, or delete something.

The `anthropic-beta: ce-plugins-2026-09-01` header is accepted but not required. A request without it must send `anthropic-version`. The Plugins API is available to Claude Enterprise organizations only. It is not available to Claude Platform (Claude Console) organizations, or to organizations with HIPAA readiness enabled.

#### Path parameters

- `marketplace_id: string`

  ID of the plugin marketplace (prefixed `marketplace_`).

#### Headers

- `"anthropic-version": optional string`

  The version of the Claude API you want to use.

  Read more about versioning and our version history [here](https://platform.claude.com/docs/en/api/versioning?sdk=http).

- `"anthropic-beta": optional array of AnthropicBeta`

  Optional header to specify the beta version(s) you want to use.

  - `string`

  - `"computer-use-2024-10-22"`

  - `"computer-use-2025-01-24"`

  - `"output-128k-2025-02-19"`

  - `"mcp-client-2025-04-04"`

  - `"mcp-client-2025-11-20"`

  - `"dev-full-thinking-2025-05-14"`

  - `"interleaved-thinking-2025-05-14"`

  - `"code-execution-2025-05-22"`

  - `"context-1m-2025-08-07"`

  - `"context-management-2025-06-27"`

  - `"model-context-window-exceeded-2025-08-26"`

  - `"fast-mode-2026-02-01"`

  - `"output-300k-2026-03-24"`

  - `"user-profiles-2026-03-24"`

  - `"user-profiles-2026-08-18"`

  - `"user-profiles-2026-09-04"`

  - `"advisor-tool-2026-03-01"`

  - `"managed-agents-2026-04-01"`

  - `"dreaming-2026-04-21"`

  - `"thinking-token-count-2026-05-13"`

  - `"server-side-fallback-2026-06-01"`

  - `"server-side-fallback-2026-07-01"`

  - `"fallback-credit-2026-06-01"`

  - `"fallback-credit-2026-07-01"`

  - `"agent-memory-2026-07-22"`

  - `"mid-conversation-tool-changes-2026-07-01"`

  - `"compact-2026-01-12"`

  - `"computer-use-2025-11-24"`

  - `"mcp-tunnels-2026-06-22"`

  - `"structured-outputs-2025-11-13"`

  - `"task-budgets-2026-03-13"`

  - `"thinking-display-updates-2026-08-18"`

  - `"mid-conversation-output-config-2026-07-01"`

  - `"thinking-binding-controls-2026-08-01"`

  - `"mid-conversation-system-clear-at-2026-08-21"`

  - `"compact-2026-09-04"`

  - `"inline-tools-2026-09-15"`

  - `"mcp-client-2026-09-15"`

  - `"ce-plugins-2026-09-01"`

  - `"spend-limit-reads-2026-09-26"`

  - `"telemetry-destinations-2026-08-11"`

  - `"webhooks-2026-10-07"`

  - `"admin-user-sign-out-2026-10-08"`

  - `"message-threads-2026-08-12"`

  - `"analytics-usage-cost-2026-08-24"`

  - `"experimental-claude-tag-2026-10-21"`

  - `"admin-ip-allowlist-2026-10-22"`

  - `"ce-claude-code-managed-settings-2026-10-06"`

  - `"ce-connectors-2026-09-16"`

  - `"ce-project-tags-2026-10-09"`

  - `"efs-2026-10-01"`

  - `"google-managed-data-controls-2026-09-01"`

  - `"mcp-client-2026-11-21"`

  - `"platform-efs-attestation-2026-11-05"`

  - `"resumption-2026-10-08"`

  - `"thinking-display-titles-2026-12-01"`

  - `"user-profiles-billing-2026-10-01"`

#### Body parameters

- `default_installation_preference: BetaPluginInstallationPreference`

  The organization-wide installation setting applied to every Plugin in the marketplace that has none of its own: one of `required`, `auto_install`, `available`, or `not_available`. Once set, it can be changed but not removed.

  - `"auto_install"`

  - `"available"`

  - `"not_available"`

  - `"required"`
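A minimal sketch that accepts only the four listed values before sending the update. It assumes `ANTHROPIC_API_KEY` holds an Admin API key with the `write:plugins` scope; the function name `set_default_preference` is hypothetical.

```bash
# Hypothetical helper: set the default for marketplace $1 to preference $2.
# Assumption: ANTHROPIC_API_KEY has the write:plugins scope.
set_default_preference() {
  local marketplace_id=$1 preference=$2
  case "$preference" in
    required | auto_install | available | not_available) ;;
    *)
      echo "unsupported preference: $preference" >&2
      return 1
      ;;
  esac
  # -d makes curl send a POST; the value is safe to inline after the check above.
  curl -sS --fail \
    "https://api.anthropic.com/v1/organizations/plugin_marketplaces/$marketplace_id" \
    -H 'Content-Type: application/json' \
    -H 'anthropic-version: 2026-10-21' \
    -H "Authorization: Bearer $ANTHROPIC_API_KEY" \
    -d "{\"default_installation_preference\": \"$preference\"}"
}
```

An empty value or `null` is rejected locally, matching the rule that the default cannot be removed.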

#### Returns

- `BetaPluginMarketplace object`

  - `type: "plugin_marketplace"`

    Always `plugin_marketplace`.

    default: plugin_marketplace

  - `id: string`

    The plugin marketplace's ID, prefixed `marketplace_`.

  - `created_at: string`

    When the plugin marketplace was created, in RFC 3339 format.

    format: date-time

  - `default_installation_preference: BetaPluginInstallationPreference or null`

    For an organization plugin marketplace, the organization-wide setting applied to every Plugin in it that has no setting of its own. Null for a member's personal plugin marketplace. One of `required`, `auto_install`, `available`, or `not_available`; a value this API does not yet name is returned as stored.

    - `"auto_install"`

    - `"available"`

    - `"not_available"`

    - `"required"`

  - `last_sync_ended_at: string or null`

    When the most recently finished synchronization attempt ended, whatever its outcome, in RFC 3339 format. For a repository plugin marketplace on which no synchronization has run yet, this is its creation time. Null for a plugin marketplace that is not synchronized from a repository.

    format: date-time

  - `last_sync_read_sha: string or null`

    The commit read by the last synchronization attempt that reached the repository, whether or not its content was then accepted (see `sync_status`). An attempt that ends in `failed_auth` or `failed_transient` leaves this value unchanged. Null until an attempt first reads the repository, and always null for a plugin marketplace that is not synchronized from a repository.

  - `name: string`

    The plugin marketplace's name, fixed for its lifetime.

  - `owner: BetaPluginOwner`

    The organization, or the member whose personal plugin marketplace it is.

    - `BetaPluginOwnerOrganization object`

      - `type: "organization"`

        The Plugin lives in a plugin marketplace the organization owns.

        default: organization

    - `BetaPluginOwnerUser object`

      - `type: "user"`

        The Plugin lives in one member's personal plugin marketplace.

        default: user

      - `user_id: string`

        The member's User ID.

  - `source: BetaPluginMarketplaceSource`

    Where the plugin marketplace's Plugins come from: `manual` when they are uploaded; `github`, `gitlab`, or `public_git` when they are synchronized from the Git repository the owner connected (nothing can be uploaded in that case); `directory` for Anthropic's own catalog, which this API does not list. A value this API does not yet name is returned as stored.

    - `"directory"`

    - `"github"`

    - `"gitlab"`

    - `"manual"`

    - `"public_git"`

  - `sync_status: "failed_auth" or "failed_content" or "failed_limits" or 3 more or null`

    Outcome of the plugin marketplace's most recent synchronization: one of `success`, `in_progress`, `failed_content`, `failed_transient`, `failed_auth`, or `failed_limits`. A value this API does not yet name is returned as stored. Null until a synchronization is first attempted, and therefore always null for a `manual` plugin marketplace.

    - `"failed_auth"`

    - `"failed_content"`

    - `"failed_limits"`

    - `"failed_transient"`

    - `"in_progress"`

    - `"success"`

#### Errors

Any method can also return the general [HTTP errors](https://platform.claude.com/docs/en/api/errors?sdk=http).

Each code below is the value of `error.details.error_code` in the response body.

- `sandbox_egress_restricted` (HTTP status 403)

  The request came from a Claude sandbox with restricted network access, and such a sandbox is not allowed to make this request. Send it from outside the sandbox, or from a sandbox with unrestricted network access.
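This endpoint also returns a 403 for a member's personal marketplace, so the status alone does not identify the cause. A minimal sketch of telling the cases apart by the value of `error.details.error_code` in the body; the function name `update_and_report` is hypothetical, and `grep` stands in for a JSON parser.

```bash
# Hypothetical helper: POST JSON body $2 to marketplace $1 and name the outcome.
update_and_report() {
  local response http_status body
  # -w appends the HTTP status code on its own final line.
  response=$(curl -sS -w '\n%{http_code}' \
    "https://api.anthropic.com/v1/organizations/plugin_marketplaces/$1" \
    -H 'Content-Type: application/json' \
    -H 'anthropic-version: 2026-10-21' \
    -H "Authorization: Bearer $ANTHROPIC_API_KEY" \
    -d "$2") || return 1
  http_status=$(printf '%s\n' "$response" | tail -n 1)
  body=$(printf '%s\n' "$response" | sed '$d')
  if [ "$http_status" = 200 ]; then
    echo "updated"
  # The code is the value of error.details.error_code in the body.
  elif [ "$http_status" = 403 ] && printf '%s\n' "$body" |
    grep -Eq '"error_code": *"sandbox_egress_restricted"'; then
    echo "blocked: resend from outside the restricted sandbox"
  else
    echo "failed with HTTP $http_status"
  fi
}
```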

#### Example

```bash
curl https://api.anthropic.com/v1/organizations/plugin_marketplaces/$MARKETPLACE_ID \
    -H 'Content-Type: application/json' \
    -H 'anthropic-version: 2026-10-21' \
    -H "Authorization: Bearer $ANTHROPIC_API_KEY" \
    -d '{
          "default_installation_preference": "available"
        }'
```

##### Response (200)

```json
{
  "id": "marketplace_01HxQ3v9KpZ2mTn8RwLc4Ys7",
  "created_at": "2026-03-14T09:26:53.589793Z",
  "default_installation_preference": "auto_install",
  "last_sync_ended_at": "2026-03-14T09:26:53.589793Z",
  "last_sync_read_sha": "9fceb02d0ae598e95dc970b74767f19372d61af8",
  "name": "engineering-tools",
  "owner": {
    "type": "organization"
  },
  "source": "directory",
  "sync_status": "success",
  "type": "plugin_marketplace"
}
```

### Validate Plugin Marketplace Repository

**POST** `/v1/organizations/plugin_marketplaces/validate_repository`

Check whether a plugin marketplace held in a public GitHub repository would
synchronize into claude.ai, without connecting or storing it.

To check a `.zip` of the marketplace directory instead, use Validate Plugin Marketplace Archive.

The report says whether `marketplace.json` is well-formed, which plugins a
synchronization would skip and why, and which plugins have warnings. A repository
that is missing, is private, or has no such branch or commit is reported, not
refused: the response is a report with `valid: false`.

Plugin sources outside the marketplace are fetched anonymously from GitHub, so a
private one is reported as not found or as needing a GitHub sign-in. A source on any
other host is not fetched here; the report notes that it will be checked when the
marketplace actually synchronizes.

Nothing is recorded on the Compliance API activity feed.

For a worked example, see [Validate marketplace content](https://platform.claude.com/docs/en/manage-claude/plugins-api?sdk=http#validate-marketplace-content)
in the Plugins API guide.

**Accepted credentials:** an Admin API key with the `read:plugins` or `write:plugins` scope. The `read:org_audit` and `read:compliance_org_data` scopes do not grant access.

**Rate limit:** 10 requests per minute per organization, shared by both validation endpoints. Each request also counts toward the 300 per minute that Plugins API `GET` requests share.

The `anthropic-beta: ce-plugins-2026-09-01` header is accepted but not required. A request without it must send `anthropic-version`. The Plugins API is available to Claude Enterprise organizations only. It is not available to Claude Platform (Claude Console) organizations, or to organizations with HIPAA readiness enabled.

#### Headers

- `"anthropic-version": optional string`

  The version of the Claude API you want to use.

  Read more about versioning and our version history [here](https://platform.claude.com/docs/en/api/versioning?sdk=http).

- `"anthropic-beta": optional array of AnthropicBeta`

  Optional header to specify the beta version(s) you want to use.

  - `string`

  - `"computer-use-2024-10-22"`

  - `"computer-use-2025-01-24"`

  - `"output-128k-2025-02-19"`

  - `"mcp-client-2025-04-04"`

  - `"mcp-client-2025-11-20"`

  - `"dev-full-thinking-2025-05-14"`

  - `"interleaved-thinking-2025-05-14"`

  - `"code-execution-2025-05-22"`

  - `"context-1m-2025-08-07"`

  - `"context-management-2025-06-27"`

  - `"model-context-window-exceeded-2025-08-26"`

  - `"fast-mode-2026-02-01"`

  - `"output-300k-2026-03-24"`

  - `"user-profiles-2026-03-24"`

  - `"user-profiles-2026-08-18"`

  - `"user-profiles-2026-09-04"`

  - `"advisor-tool-2026-03-01"`

  - `"managed-agents-2026-04-01"`

  - `"dreaming-2026-04-21"`

  - `"thinking-token-count-2026-05-13"`

  - `"server-side-fallback-2026-06-01"`

  - `"server-side-fallback-2026-07-01"`

  - `"fallback-credit-2026-06-01"`

  - `"fallback-credit-2026-07-01"`

  - `"agent-memory-2026-07-22"`

  - `"mid-conversation-tool-changes-2026-07-01"`

  - `"compact-2026-01-12"`

  - `"computer-use-2025-11-24"`

  - `"mcp-tunnels-2026-06-22"`

  - `"structured-outputs-2025-11-13"`

  - `"task-budgets-2026-03-13"`

  - `"thinking-display-updates-2026-08-18"`

  - `"mid-conversation-output-config-2026-07-01"`

  - `"thinking-binding-controls-2026-08-01"`

  - `"mid-conversation-system-clear-at-2026-08-21"`

  - `"compact-2026-09-04"`

  - `"inline-tools-2026-09-15"`

  - `"mcp-client-2026-09-15"`

  - `"ce-plugins-2026-09-01"`

  - `"spend-limit-reads-2026-09-26"`

  - `"telemetry-destinations-2026-08-11"`

  - `"webhooks-2026-10-07"`

  - `"admin-user-sign-out-2026-10-08"`

  - `"message-threads-2026-08-12"`

  - `"analytics-usage-cost-2026-08-24"`

  - `"experimental-claude-tag-2026-10-21"`

  - `"admin-ip-allowlist-2026-10-22"`

  - `"ce-claude-code-managed-settings-2026-10-06"`

  - `"ce-connectors-2026-09-16"`

  - `"ce-project-tags-2026-10-09"`

  - `"efs-2026-10-01"`

  - `"google-managed-data-controls-2026-09-01"`

  - `"mcp-client-2026-11-21"`

  - `"platform-efs-attestation-2026-11-05"`

  - `"resumption-2026-10-08"`

  - `"thinking-display-titles-2026-12-01"`

  - `"user-profiles-billing-2026-10-01"`

#### Body parameters

- `repository_url: string`

  The `https://` URL of a public repository on github.com that holds the marketplace. The request returns a 400 if the URL is longer than 2,048 characters, uses any other host or scheme, has a port other than 443 or 80, contains credentials, or does not name exactly `owner/repo` (a trailing `.git` or `/` is accepted). A private or missing repository is reported in the response, not refused.

  minLength: 1

- `ref: optional string or null`

  The branch whose tip to validate, or the full 40-character SHA of the commit to validate. When omitted, the branch a synchronization would read is used (usually the repository's default branch); if that is not the default branch, the report's `ref` says which branch was read. The request returns a 400 if the value is empty, is longer than 255 characters, contains `..`, or contains a character other than ASCII letters, digits, `.`, `_`, `-`, `+`, and `/`. Any other value that is not a 40-character SHA is read as a branch name; if the repository has no such branch, the response is a report with `valid: false`, not a 400.

  minLength: 1
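The 400 rules for both parameters can be approximated locally, which saves requests against the rate limit. A minimal sketch with hypothetical function names. The server's own check remains authoritative.

```bash
# Hypothetical helper: succeed if $1 looks like an acceptable repository_url.
check_repository_url() {
  [ "${#1}" -le 2048 ] || return 1
  # Anchoring on the host also rules out credentials such as user@github.com.
  printf '%s\n' "$1" |
    grep -Eq '^https://github\.com(:(443|80))?/[^/[:space:]]+/[^/[:space:]]+/?$'
}

# Hypothetical helper: print "commit" or "branch" for a valid ref, else fail.
# The subshell body keeps the LC_ALL change (ASCII-only ranges) local.
classify_ref() (
  LC_ALL=C
  [ -n "$1" ] && [ "${#1}" -le 255 ] || exit 1
  case "$1" in
    *..* | *[!A-Za-z0-9._+/-]*) exit 1 ;;
  esac
  # A full commit SHA is 40 hex characters.
  if printf '%s\n' "$1" | grep -Eq '^[0-9a-fA-F]{40}$'; then
    echo commit
  else
    echo branch
  fi
)
```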

#### Returns

- `BetaPluginMarketplaceValidationReport object`

  The outcome of validating plugin marketplace content: a report, not a
  stored object, so nothing in it can be retrieved afterwards.

  - `type: "plugin_marketplace_validation_report"`

    Always `plugin_marketplace_validation_report`.

    default: plugin_marketplace_validation_report

  - `commit_sha: string or null`

    The full SHA of the commit that was validated. For a repository, the commit that was read. For an uploaded archive, the commit recorded in the archive's comment (as a Git host's download writes it; not verified). Null otherwise.

  - `manifest_error: string or null`

    Set when nothing could be validated: the repository or archive could not be read, or `marketplace.json` is missing, malformed, or over a limit. Null otherwise.

  - `manifest_error_code: string or null`

    A stable identifier for `manifest_error`; null when `manifest_error` is null. For these codes, try the same request again later: `marketplace_host_rate_limited`, `marketplace_host_server_error`, `marketplace_host_timeout`, `marketplace_host_unreachable`, `marketplace_repo_access_denied`, `marketplace_validate_deadline_exceeded`, `marketplace_validate_network_error`. Note that `marketplace_validate_deadline_exceeded` can recur when plugin sources outside the marketplace are too many or too large. Any other code usually means something needs fixing, which `manifest_error` describes. More codes may be added.

  - `plugin_errors: array of BetaPluginMarketplaceValidationPluginErrorObject`

    One entry per plugin a synchronization would skip entirely, identified by the plugin's name in `marketplace.json`.

    - `error: string`

      Why the plugin would be skipped by a synchronization.

    - `error_code: string`

      A stable identifier for the reason; branch on this value. For these codes, try the same request again later: `marketplace_host_rate_limited`, `marketplace_host_server_error`, `marketplace_host_timeout`, `marketplace_host_unreachable`, `marketplace_repo_access_denied`, `marketplace_sync_transient_fetch_budget_exhausted`. Any other code usually means something needs fixing, which `error` describes. More codes may be added.

    - `name: string`

      The plugin's name, as its entry in marketplace.json declares it.

  - `plugin_warnings: array of BetaPluginMarketplaceValidationPluginWarnings`

    One entry per plugin that has warnings, identified by the plugin's name in `marketplace.json`.

    - `name: string`

      The plugin's name, as its entry in marketplace.json declares it.

    - `warnings: array of BetaPluginMarketplaceValidationPluginWarning`

      The plugin's warnings.

      - `error_code: string`

        A stable identifier for the kind of warning. `message` says what to do, if anything. More codes may be added.

      - `message: string`

        What the warning is about, such as what would be left out and why.

  - `ref: string or null`

    For a repository, the branch that was read by name: the one requested, or else the branch a synchronization of this repository is set to read. Null in three cases: no branch is named or set and the repository's default branch was read, the request named a commit SHA, or the content was an uploaded archive.

  - `total_plugin_count: number`

    How many plugins `marketplace.json` declares; 0 when it could not be read.

  - `valid: boolean`

    True when `marketplace.json` is well-formed and no plugin would be skipped. Warnings never make it false.
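The retry guidance for `manifest_error_code` and for each `plugin_errors` entry's `error_code` can be sketched as one lookup. The function name `next_step_for_code` is hypothetical, and treating an unknown code as something to fix is an assumption, since more codes may be added.

```bash
# Hypothetical helper: print "retry" or "fix" for a validation error code.
next_step_for_code() {
  case "$1" in
    # Listed as retryable for both manifest_error_code and plugin error_code.
    marketplace_host_rate_limited | marketplace_host_server_error | \
    marketplace_host_timeout | marketplace_host_unreachable | \
    marketplace_repo_access_denied)
      echo retry ;;
    # Listed as retryable for manifest_error_code only.
    marketplace_validate_deadline_exceeded | marketplace_validate_network_error)
      echo retry ;;
    # Listed as retryable for plugin error_code only.
    marketplace_sync_transient_fetch_budget_exhausted)
      echo retry ;;
    # Assumption: any other code, including a new one, needs a fix.
    *)
      echo fix ;;
  esac
}
```

A caller would likely cap its retries, because `marketplace_validate_deadline_exceeded` can recur for the same content.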

#### Errors

Any method can also return the general [HTTP errors](https://platform.claude.com/docs/en/api/errors?sdk=http).

Each code below is the value of `error.details.error_code` in the response body.

- `sandbox_egress_restricted` (HTTP status 403)

  The request came from a Claude sandbox with restricted network access, and such a sandbox is not allowed to make this request. Send it from outside the sandbox, or from a sandbox with unrestricted network access.

#### Example

```bash
curl https://api.anthropic.com/v1/organizations/plugin_marketplaces/validate_repository \
    -H 'Content-Type: application/json' \
    -H 'anthropic-version: 2026-10-21' \
    -H "Authorization: Bearer $ANTHROPIC_API_KEY" \
    -d '{
          "repository_url": "https://github.com/example-org/example-marketplace",
          "ref": "main"
        }'
```

##### Response (200)

```json
{
  "commit_sha": "9fceb02d0ae598e95dc970b74767f19372d61af8",
  "manifest_error": "manifest_error",
  "manifest_error_code": "marketplace_sync_manifest_not_found",
  "plugin_errors": [
    {
      "error": "error",
      "error_code": "marketplace_sync_plugin_missing_manifest",
      "name": "name"
    }
  ],
  "plugin_warnings": [
    {
      "name": "name",
      "warnings": [
        {
          "error_code": "marketplace_sync_zipball_symlink_dangling",
          "message": "message"
        }
      ]
    }
  ],
  "ref": "main",
  "total_plugin_count": 0,
  "type": "plugin_marketplace_validation_report",
  "valid": false
}
```
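A 200 response does not mean the marketplace passed, so a script has to read `valid`. A minimal sketch that checks several branches and pauses 6 seconds per request to stay within 10 requests per minute. It assumes no other client shares that limit and that the arguments need no JSON escaping; the function name `validate_branches` is hypothetical.

```bash
# Hypothetical helper: validate each branch ($2...) of repository $1.
# Returns 0 if all are valid, 1 if any is invalid, 2 on an HTTP error.
# Assumption: the URL and branch names need no JSON escaping.
validate_branches() {
  local repo=$1 ref report failed=0
  shift
  for ref in "$@"; do
    report=$(curl -sS --fail \
      https://api.anthropic.com/v1/organizations/plugin_marketplaces/validate_repository \
      -H 'Content-Type: application/json' \
      -H 'anthropic-version: 2026-10-21' \
      -H "Authorization: Bearer $ANTHROPIC_API_KEY" \
      -d "{\"repository_url\": \"$repo\", \"ref\": \"$ref\"}") || return 2
    if printf '%s\n' "$report" | grep -Eq '"valid": *true'; then
      echo "$ref: valid"
    else
      echo "$ref: invalid"
      failed=1
    fi
    # 60 s / 10 requests; assumes no other client uses the same limit.
    sleep 6
  done
  return "$failed"
}
```

For example: `validate_branches https://github.com/example-org/example-marketplace main`.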

### Validate Plugin Marketplace Archive

**POST** `/v1/organizations/plugin_marketplaces/validate_archive`

Check whether a plugin marketplace, uploaded as a `.zip` of the marketplace
directory, would synchronize into claude.ai, without connecting or storing it.

To check a public GitHub repository instead, use Validate Plugin Marketplace Repository.

The report says whether `marketplace.json` is well-formed, which plugins a
synchronization would skip and why, and which plugins have warnings. An archive that
cannot be read as a marketplace is reported, not refused: the response is a report
with `valid: false`.

Plugin sources outside the marketplace are fetched anonymously from GitHub, so a
private one is reported as not found or as needing a GitHub sign-in. A source on any
other host is not fetched here; the report notes that it will be checked when the
marketplace actually synchronizes.

Nothing is recorded on the Compliance API activity feed.

For a worked example, see [Validate marketplace content](https://platform.claude.com/docs/en/manage-claude/plugins-api?sdk=http#validate-marketplace-content)
in the Plugins API guide.

**Accepted credentials:** an Admin API key with the `read:plugins` or `write:plugins` scope. The `read:org_audit` and `read:compliance_org_data` scopes do not grant access.

**Rate limit:** 10 requests per minute per organization, shared by both validation endpoints. Each request also counts toward the 300 per minute that Plugins API `GET` requests share.

The `anthropic-beta: ce-plugins-2026-09-01` header is accepted but not required. A request without it must send `anthropic-version`. The Plugins API is available to Claude Enterprise organizations only. It is not available to Claude Platform (Claude Console) organizations, or to organizations with HIPAA readiness enabled.

#### Headers

- `"anthropic-version": optional string`

  The version of the Claude API you want to use.

  Read more about versioning and our version history [here](https://platform.claude.com/docs/en/api/versioning?sdk=http).

- `"anthropic-beta": optional array of AnthropicBeta`

  Optional header to specify the beta version(s) you want to use.

  - `string`

  - `"computer-use-2024-10-22"`

  - `"computer-use-2025-01-24"`

  - `"output-128k-2025-02-19"`

  - `"mcp-client-2025-04-04"`

  - `"mcp-client-2025-11-20"`

  - `"dev-full-thinking-2025-05-14"`

  - `"interleaved-thinking-2025-05-14"`

  - `"code-execution-2025-05-22"`

  - `"context-1m-2025-08-07"`

  - `"context-management-2025-06-27"`

  - `"model-context-window-exceeded-2025-08-26"`

  - `"fast-mode-2026-02-01"`

  - `"output-300k-2026-03-24"`

  - `"user-profiles-2026-03-24"`

  - `"user-profiles-2026-08-18"`

  - `"user-profiles-2026-09-04"`

  - `"advisor-tool-2026-03-01"`

  - `"managed-agents-2026-04-01"`

  - `"dreaming-2026-04-21"`

  - `"thinking-token-count-2026-05-13"`

  - `"server-side-fallback-2026-06-01"`

  - `"server-side-fallback-2026-07-01"`

  - `"fallback-credit-2026-06-01"`

  - `"fallback-credit-2026-07-01"`

  - `"agent-memory-2026-07-22"`

  - `"mid-conversation-tool-changes-2026-07-01"`

  - `"compact-2026-01-12"`

  - `"computer-use-2025-11-24"`

  - `"mcp-tunnels-2026-06-22"`

  - `"structured-outputs-2025-11-13"`

  - `"task-budgets-2026-03-13"`

  - `"thinking-display-updates-2026-08-18"`

  - `"mid-conversation-output-config-2026-07-01"`

  - `"thinking-binding-controls-2026-08-01"`

  - `"mid-conversation-system-clear-at-2026-08-21"`

  - `"compact-2026-09-04"`

  - `"inline-tools-2026-09-15"`

  - `"mcp-client-2026-09-15"`

  - `"ce-plugins-2026-09-01"`

  - `"spend-limit-reads-2026-09-26"`

  - `"telemetry-destinations-2026-08-11"`

  - `"webhooks-2026-10-07"`

  - `"admin-user-sign-out-2026-10-08"`

  - `"message-threads-2026-08-12"`

  - `"analytics-usage-cost-2026-08-24"`

  - `"experimental-claude-tag-2026-10-21"`

  - `"admin-ip-allowlist-2026-10-22"`

  - `"ce-claude-code-managed-settings-2026-10-06"`

  - `"ce-connectors-2026-09-16"`

  - `"ce-project-tags-2026-10-09"`

  - `"efs-2026-10-01"`

  - `"google-managed-data-controls-2026-09-01"`

  - `"mcp-client-2026-11-21"`

  - `"platform-efs-attestation-2026-11-05"`

  - `"resumption-2026-10-08"`

  - `"thinking-display-titles-2026-12-01"`

  - `"user-profiles-billing-2026-10-01"`

#### Body parameters (form-data)

- `archive: file`

  A `.zip` of the marketplace directory (its contents at the root, or wrapped in one folder as a Git host's download produces), sent as a file part with a filename. It must be DEFLATE- or STORE-compressed and at most 32 MB. A part sent without a filename, a second archive part, or any other form field returns a 400; a larger archive returns a 413.

  format: binary
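A minimal sketch of uploading the archive as a single file part. The function name `validate_archive_file` is hypothetical, and reading 32 MB as 32,000,000 bytes is a conservative assumption.

```bash
# Hypothetical helper: upload the .zip at path $1 for validation.
validate_archive_file() {
  local size
  size=$(wc -c < "$1") || return 1
  # Assumption: 32 MB is read as 32,000,000 bytes to stay under the limit.
  if [ "$size" -gt 32000000 ]; then
    echo "archive is larger than 32 MB" >&2
    return 1
  fi
  # The @ prefix makes curl send a file part that includes a filename,
  # and -F sets the multipart/form-data Content-Type.
  curl -sS --fail \
    https://api.anthropic.com/v1/organizations/plugin_marketplaces/validate_archive \
    -H 'anthropic-version: 2026-10-21' \
    -H "Authorization: Bearer $ANTHROPIC_API_KEY" \
    -F "archive=@$1"
}
```

If the marketplace directory is the root of a Git checkout, `git archive --format=zip -o marketplace.zip HEAD` builds a suitable file to pass to `validate_archive_file marketplace.zip`.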

#### Returns

- `BetaPluginMarketplaceValidationReport object`

  The outcome of validating plugin marketplace content: a report, not a
  stored object, so nothing in it can be retrieved afterwards.

  - `type: "plugin_marketplace_validation_report"`

    Always `plugin_marketplace_validation_report`.

    default: plugin_marketplace_validation_report

  - `commit_sha: string or null`

    The full SHA of the commit that was validated. For a repository, this is the commit that was read. For an uploaded archive, it is the commit recorded in the archive's comment (as a Git host's download writes it; not verified), or null if none is recorded.

  - `manifest_error: string or null`

    Set when nothing could be validated: the repository or archive could not be read, or marketplace.json is missing, malformed or over a limit. Null otherwise.

  - `manifest_error_code: string or null`

    A stable identifier for `manifest_error`; null when `manifest_error` is null. For these codes, try the same request again later: `marketplace_host_rate_limited`, `marketplace_host_server_error`, `marketplace_host_timeout`, `marketplace_host_unreachable`, `marketplace_repo_access_denied`, `marketplace_validate_deadline_exceeded`, `marketplace_validate_network_error`. Any other code usually means there is something to fix, which `manifest_error` describes. More codes may be added. `marketplace_validate_deadline_exceeded` can recur when there are too many plugin sources outside the marketplace, or when they are too large.

  - `plugin_errors: array of BetaPluginMarketplaceValidationPluginErrorObject`

    One entry per plugin a synchronization would skip entirely, keyed by the plugin's name in marketplace.json.

    - `error: string`

      Why a synchronization would skip the plugin.

    - `error_code: string`

      A stable identifier for the reason; branch on this value. For these codes, try the same request again later: `marketplace_host_rate_limited`, `marketplace_host_server_error`, `marketplace_host_timeout`, `marketplace_host_unreachable`, `marketplace_repo_access_denied`, `marketplace_sync_transient_fetch_budget_exhausted`. Any other code usually means there is something to fix, which `error` describes. More codes may be added.

    - `name: string`

      The plugin's name, as its entry in marketplace.json declares it.

  - `plugin_warnings: array of BetaPluginMarketplaceValidationPluginWarnings`

    One entry per plugin that has warnings, keyed by the plugin's name in marketplace.json.

    - `name: string`

      The plugin's name, as its entry in marketplace.json declares it.

    - `warnings: array of BetaPluginMarketplaceValidationPluginWarning`

      The plugin's warnings.

      - `error_code: string`

        A stable identifier for the kind of warning. `message` says what to do, if anything. More codes may be added.

      - `message: string`

        What the warning is about, such as what would be left out and why.

  - `ref: string or null`

    For a repository, the branch that was read by name: the one requested or, if none was requested, the branch a synchronization of this repository is set to read. Null in three cases: no branch is named or set and the repository's default branch was read, the request was by commit SHA, or the request uploaded an archive.

  - `total_plugin_count: number`

    How many plugins marketplace.json declares; 0 when it could not be read.

  - `valid: boolean`

    True when marketplace.json is well-formed and no plugin would be skipped; warnings never make it false.
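
The retryable codes for `manifest_error_code` and for a plugin's `error_code` overlap but are not identical. A minimal sketch of branching on them follows; the function name and the `manifest`/`plugin` labels are hypothetical, and, as the descriptions above say, any other code usually means something to fix.

```bash
# Hypothetical helper: succeed when the code is one to retry later.
# $1 is "manifest" (manifest_error_code) or "plugin" (plugin_errors[].error_code).
# $2 is the code itself.
is_retryable() {
  # Codes listed as retryable for both fields.
  case "$2" in
    marketplace_host_rate_limited | marketplace_host_server_error | \
    marketplace_host_timeout | marketplace_host_unreachable | \
    marketplace_repo_access_denied)
      return 0 ;;
  esac
  # Codes listed as retryable for only one of the fields.
  case "$1:$2" in
    manifest:marketplace_validate_deadline_exceeded | \
    manifest:marketplace_validate_network_error | \
    plugin:marketplace_sync_transient_fetch_budget_exhausted)
      return 0 ;;
  esac
  # Any other code usually means something to fix; more codes may be added.
  return 1
}
```

Because `marketplace_validate_deadline_exceeded` can recur, a caller would likely cap the number of retries.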

#### Errors

Any method can also return the general [HTTP errors](https://platform.claude.com/docs/en/api/errors?sdk=http).

Each code below is the value of `error.details.error_code` in the response body.

- `unsupported_charset` (HTTP status 400)

  The request's `Content-Type` header names a charset other than UTF-8, ISO-8859-1 or US-ASCII. Send the request with no charset, or with one of these.

- `sandbox_egress_restricted` (HTTP status 403)

  The request came from a Claude sandbox with restricted network access, which cannot call this endpoint. Send it from outside the sandbox, or from a sandbox with unrestricted network access.

#### Example

```bash
curl https://api.anthropic.com/v1/organizations/plugin_marketplaces/validate_archive \
    -H 'Content-Type: multipart/form-data' \
    -H 'anthropic-version: 2026-10-21' \
    -H "Authorization: Bearer $ANTHROPIC_API_KEY" \
    -F 'archive=@/path/to/archive'
```

##### Response (200)

```json
{
  "commit_sha": "9fceb02d0ae598e95dc970b74767f19372d61af8",
  "manifest_error": "manifest_error",
  "manifest_error_code": "marketplace_sync_manifest_not_found",
  "plugin_errors": [
    {
      "error": "error",
      "error_code": "marketplace_sync_plugin_missing_manifest",
      "name": "name"
    }
  ],
  "plugin_warnings": [
    {
      "name": "name",
      "warnings": [
        {
          "error_code": "marketplace_sync_zipball_symlink_dangling",
          "message": "message"
        }
      ]
    }
  ],
  "ref": "main",
  "total_plugin_count": 0,
  "type": "plugin_marketplace_validation_report",
  "valid": false
}
```

## Organization › Academy › Enrollments

### List Academy Enrollments

**GET** `/v1/organizations/academy/enrollments`

List the Academy Enrollments of the organization's members. Each one shows a member's progress in one Claude Academy course.

The list includes only current members' enrollments that count toward the organization. An enrollment usually counts toward the organization that the member was signed in to when they enrolled. An enrollment can leave the list without notice, such as when a member leaves the organization or deletes their Claude Academy data.

**Accepted credentials:** an Admin API key with the `read:academy` scope.

This endpoint is available to Claude Enterprise organizations only. It is not available to Claude Platform (Claude Console) organizations, or to organizations with HIPAA readiness enabled.

#### Query parameters

- `limit: optional number`

  Number of items to return per page.

  Defaults to `20`. Ranges from `1` to `1000`.

  default: 20, minimum: 1, maximum: 1000

- `order: optional "asc" or "desc"`

  Sort direction. Defaults to `desc`, newest first.

  default: desc

  - `"asc"`

  - `"desc"`

- `order_by: optional "created_at" or "updated_at"`

  Timestamp field to sort by. Defaults to `created_at`. Enrollments with the same timestamp are sorted by `id`.

  default: created_at

  - `"created_at"`

  - `"updated_at"`

- `page: optional string`

  Optionally set to the `next_page` token from the previous response.

  minLength: 1, maxLength: 1024

- `"updated_at[gt]": optional string`

  Filter by `updated_at`, as an RFC 3339 timestamp. Also set `order_by=updated_at`. You can combine `[gte]`, `[gt]`, `[lte]` and `[lt]`. `[gte]` and `[gt]` also return enrollments updated slightly before the timestamp.

  format: date-time

- `"updated_at[gte]": optional string`

  Filter by `updated_at`, as an RFC 3339 timestamp. Also set `order_by=updated_at`. You can combine `[gte]`, `[gt]`, `[lte]` and `[lt]`. `[gte]` and `[gt]` also return enrollments updated slightly before the timestamp.

  format: date-time

- `"updated_at[lt]": optional string`

  Filter by `updated_at`, as an RFC 3339 timestamp. Also set `order_by=updated_at`. You can combine `[gte]`, `[gt]`, `[lte]` and `[lt]`. `[gte]` and `[gt]` also return enrollments updated slightly before the timestamp.

  format: date-time

- `"updated_at[lte]": optional string`

  Filter by `updated_at`, as an RFC 3339 timestamp. Also set `order_by=updated_at`. You can combine `[gte]`, `[gt]`, `[lte]` and `[lt]`. `[gte]` and `[gt]` also return enrollments updated slightly before the timestamp.

  format: date-time
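
A minimal sketch of an incremental fetch that pairs an `updated_at` bound with `order_by=updated_at`. The function name is hypothetical, and ascending order is a choice made for this example rather than a requirement.

```bash
# Hypothetical helper: fetch the first page of enrollments updated since $1,
# an RFC 3339 timestamp such as 2026-12-01T00:00:00Z.
list_enrollments_updated_since() {
  # --data-urlencode encodes only the value, so the brackets in
  # updated_at[gte] are written already encoded as %5B and %5D.
  # Assumption: order=asc, so the oldest changes come first.
  curl -sS -G https://api.anthropic.com/v1/organizations/academy/enrollments \
      -H 'anthropic-version: 2026-10-21' \
      -H "Authorization: Bearer $ANTHROPIC_API_KEY" \
      --data-urlencode 'order_by=updated_at' \
      --data-urlencode 'order=asc' \
      --data-urlencode "updated_at%5Bgte%5D=$1"
}
```

Since `[gte]` can return enrollments updated slightly before the timestamp, consecutive fetches can overlap; storing enrollments keyed by `id` keeps the overlap harmless.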

#### Headers

- `"anthropic-version": optional string`

  The version of the Claude API you want to use.

  Read more about versioning and our version history [here](https://platform.claude.com/docs/en/api/versioning?sdk=http).

- `"anthropic-beta": optional array of AnthropicBeta`

  Optional header to specify the beta version(s) you want to use.

  - `string`

  - `"computer-use-2024-10-22"`

  - `"computer-use-2025-01-24"`

  - `"output-128k-2025-02-19"`

  - `"mcp-client-2025-04-04"`

  - `"mcp-client-2025-11-20"`

  - `"dev-full-thinking-2025-05-14"`

  - `"interleaved-thinking-2025-05-14"`

  - `"code-execution-2025-05-22"`

  - `"context-1m-2025-08-07"`

  - `"context-management-2025-06-27"`

  - `"model-context-window-exceeded-2025-08-26"`

  - `"fast-mode-2026-02-01"`

  - `"output-300k-2026-03-24"`

  - `"user-profiles-2026-03-24"`

  - `"user-profiles-2026-08-18"`

  - `"user-profiles-2026-09-04"`

  - `"advisor-tool-2026-03-01"`

  - `"managed-agents-2026-04-01"`

  - `"dreaming-2026-04-21"`

  - `"thinking-token-count-2026-05-13"`

  - `"server-side-fallback-2026-06-01"`

  - `"server-side-fallback-2026-07-01"`

  - `"fallback-credit-2026-06-01"`

  - `"fallback-credit-2026-07-01"`

  - `"agent-memory-2026-07-22"`

  - `"mid-conversation-tool-changes-2026-07-01"`

  - `"compact-2026-01-12"`

  - `"computer-use-2025-11-24"`

  - `"mcp-tunnels-2026-06-22"`

  - `"structured-outputs-2025-11-13"`

  - `"task-budgets-2026-03-13"`

  - `"thinking-display-updates-2026-08-18"`

  - `"mid-conversation-output-config-2026-07-01"`

  - `"thinking-binding-controls-2026-08-01"`

  - `"mid-conversation-system-clear-at-2026-08-21"`

  - `"compact-2026-09-04"`

  - `"inline-tools-2026-09-15"`

  - `"mcp-client-2026-09-15"`

  - `"ce-plugins-2026-09-01"`

  - `"spend-limit-reads-2026-09-26"`

  - `"telemetry-destinations-2026-08-11"`

  - `"webhooks-2026-10-07"`

  - `"admin-user-sign-out-2026-10-08"`

  - `"message-threads-2026-08-12"`

  - `"analytics-usage-cost-2026-08-24"`

  - `"experimental-claude-tag-2026-10-21"`

  - `"admin-ip-allowlist-2026-10-22"`

  - `"ce-claude-code-managed-settings-2026-10-06"`

  - `"ce-connectors-2026-09-16"`

  - `"ce-project-tags-2026-10-09"`

  - `"efs-2026-10-01"`

  - `"google-managed-data-controls-2026-09-01"`

  - `"mcp-client-2026-11-21"`

  - `"platform-efs-attestation-2026-11-05"`

  - `"resumption-2026-10-08"`

  - `"thinking-display-titles-2026-12-01"`

  - `"user-profiles-billing-2026-10-01"`

#### Returns

- `data: array of BetaAcademyEnrollment`

  - `type: "academy_enrollment"`

    default: academy_enrollment

  - `id: string`

    Tagged ID of the enrollment (`acen_` prefix).

  - `actor: BetaAcademyEnrollmentActor`

    The member whose enrollment this is. Check `type` before reading the other fields, because more types may be added.

    - `BetaAcademyEnrollmentUserActor object`

      The member whose enrollment this is.

      - `type: "user_actor"`

        default: user_actor

      - `email_address: string or null`

        The member's email address; null if they have no verified one.

      - `user_id: string`

        Tagged ID of the user (`user_` prefix).

  - `badge_issued_at: string or null`

    RFC 3339 timestamp of when the member's badge for the course was issued; null while the member has no badge.

    format: date-time

  - `course_id: string`

    ID of the course (`acco_` prefix).

  - `course_title: string or null`

    The course's current title, in English; null when the course is no longer offered to the organization.

  - `created_at: string`

    RFC 3339 timestamp of when the member first enrolled.

    format: date-time

  - `status: BetaAcademyEnrollmentStatus`

    The member's progress in the course. Treat a `type` that you do not recognize as not completed.

    - `BetaAcademyEnrollmentEnrolledStatus object`

      The member has enrolled.

      - `type: "enrolled"`

        default: enrolled

    - `BetaAcademyEnrollmentInProgressStatus object`

      The member has started a lesson.

      - `type: "in_progress"`

        default: in_progress

    - `BetaAcademyEnrollmentCompletedStatus object`

      The member has completed the course.

      - `type: "completed"`

        default: completed

      - `completed_at: string or null`

        RFC 3339 timestamp of when the member completed the course; null when the date is not known.

        format: date-time

    - `BetaAcademyEnrollmentWithdrawnStatus object`

      The member has withdrawn from the course.

      - `type: "withdrawn"`

        default: withdrawn

  - `updated_at: string`

    RFC 3339 timestamp of the most recent of these events: Claude Academy recorded the enrollment, `status` or `badge_issued_at` changed, or the member moved the enrollment to this organization.

    format: date-time

- `next_page: string or null`

  Token to pass as `page` in the next request to retrieve the next page of data.
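
Both `status` and `actor` are tagged by `type`, and a client can receive values it does not recognize. A minimal sketch of handling them defensively follows; the function names and the `unknown` placeholder are hypothetical, and the field values are assumed to be extracted from the response already.

```bash
# Hypothetical helper: succeed only for status.type "completed".
# Every other value, including an unrecognized one, counts as not completed.
is_completed() {
  case "$1" in
    completed) return 0 ;;
    *) return 1 ;;
  esac
}

# Hypothetical helper: print user_id ($2) only when actor.type ($1) is
# "user_actor"; otherwise print the hypothetical placeholder "unknown".
actor_id() {
  case "$1" in
    user_actor) printf '%s\n' "$2" ;;
    *) printf '%s\n' 'unknown' ;;
  esac
}
```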

#### Example

```bash
curl https://api.anthropic.com/v1/organizations/academy/enrollments \
    -H 'anthropic-version: 2026-10-21' \
    -H "Authorization: Bearer $ANTHROPIC_API_KEY"
```

##### Response (200)

```json
{
  "data": [
    {
      "id": "acen_01HXYZABCDEFGH",
      "actor": {
        "email_address": "user@example.com",
        "type": "user_actor",
        "user_id": "user_01WxYzAbCdEfGhJkMnPqRsTu"
      },
      "badge_issued_at": "2026-12-08T18:04:10Z",
      "course_id": "acco_tk9do23ky8ac",
      "course_title": "Claude Code 101",
      "created_at": "2026-12-03T16:20:00Z",
      "status": {
        "type": "enrolled"
      },
      "type": "academy_enrollment",
      "updated_at": "2026-12-08T18:04:10Z"
    }
  ],
  "next_page": "next_page"
}
```
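
A minimal sketch of reading every page by passing each `next_page` token back as `page`. The function name is hypothetical, and it assumes that a null `next_page` marks the last page and that the token contains no quote characters.

```bash
# Hypothetical helper: print the JSON body of every page of enrollments.
list_all_enrollments() {
  page=''
  while :; do
    # Send "page" only after the first request has returned a token.
    if [ -n "$page" ]; then
      set -- --data-urlencode "page=$page"
    else
      set --
    fi
    body=$(curl -fsS -G https://api.anthropic.com/v1/organizations/academy/enrollments \
        -H 'anthropic-version: 2026-10-21' \
        -H "Authorization: Bearer $ANTHROPIC_API_KEY" \
        --data-urlencode 'limit=1000' "$@") || return 1
    printf '%s\n' "$body"
    # Assumption: the token has no quotes; a null next_page yields an empty string.
    page=$(printf '%s\n' "$body" | sed -n 's/.*"next_page": *"\([^"]*\)".*/\1/p')
    # Assumption: a null next_page means this was the last page.
    [ -n "$page" ] || break
  done
}
```

The `sed` expression avoids extra dependencies; a JSON parser such as `jq` is more robust for production use.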

## Organization › Connectors

### List Connectors

**GET** `/v1/organizations/connectors`

List the organization's Connectors, the most recently added first.

A Connector is a remote MCP server available to the organization's members. The
organization adds it from the connector directory in claude.ai, as a custom connector
by URL, or by approving a Connector Request; Anthropic can also add it (see
`created_by`). A removed connector is not listed. `enabled` is the owner's on/off
switch, and `tool_policies` holds the most permissive setting the owner lets members
choose for each tool, with `*` as the connector-wide default. To see what each RBAC
Role grants for a connector, use the List Connector RBAC Roles endpoint.

**Accepted credentials:** an Admin API key with the `read:connectors` or `read:org_audit` scope, or a Compliance Access Key with the `read:compliance_org_data` scope. The `read:compliance_org_data` scope is accepted only while the Compliance API is enabled.

Every request must include the beta header `anthropic-beta: ce-connectors-2026-09-16`. A request without it returns `404`, exactly as if the endpoint did not exist. The Connectors API is in beta and is available to Claude Enterprise organizations only. It is not available to Claude Platform (Claude Console) organizations, or to organizations with HIPAA readiness enabled.

#### Query parameters

- `"created_at[gt]": optional string`

  RFC 3339 timestamp bound on `created_at`. You can combine `[gte]`, `[gt]`, `[lte]` and `[lt]`.

  format: date-time

- `"created_at[gte]": optional string`

  RFC 3339 timestamp bound on `created_at`. You can combine `[gte]`, `[gt]`, `[lte]` and `[lt]`.

  format: date-time

- `"created_at[lt]": optional string`

  RFC 3339 timestamp bound on `created_at`. You can combine `[gte]`, `[gt]`, `[lte]` and `[lt]`.

  format: date-time

- `"created_at[lte]": optional string`

  RFC 3339 timestamp bound on `created_at`. You can combine `[gte]`, `[gt]`, `[lte]` and `[lt]`.

  format: date-time

- `"directory_connector_ids[]": optional array of string`

  Only connectors added from these directory listings (prefixed `mcpd_`); at most 100.

- `enabled: optional boolean`

  Only connectors whose `enabled` switch has this value.

- `installation_source: optional "custom" or "directory"`

  Only connectors added this way: `directory` or `custom`.

  - `"custom"`

  - `"directory"`

- `limit: optional number`

  Page size; default 20, max 100.

  default: 20, minimum: 1, maximum: 100

- `organization_id: optional string`

  The organization to read, given as its UUID or its `org_`-prefixed ID; a value that is neither returns a 400. A `read:compliance_org_data` or `read:org_audit` key created for all of a parent organization's linked organizations can pass a child organization of that parent, to read it instead of the organization the key was created in. An organization that is not a child of the key's parent, or where the Connectors API is not available, returns a 404. Any other key may pass only its own organization's ID here; another organization returns a 404. A key with no organization of its own must always pass `organization_id`.

- `page: optional string`

  Opaque cursor from a previous response's `next_page`.
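
A minimal sketch of filtering by several directory listings at once. The function name is hypothetical, and it assumes `directory_connector_ids[]` is sent as one repeated query parameter per ID.

```bash
# Hypothetical helper: list connectors added from the mcpd_ listings given as arguments.
list_connectors_from_listings() {
  # The filter accepts at most 100 IDs.
  if [ "$#" -gt 100 ]; then
    echo 'at most 100 directory listing IDs are allowed' >&2
    return 1
  fi
  # Replace each ID argument with a curl option pair.
  # Assumption: the array is sent by repeating the parameter (%5B%5D is "[]").
  for id in "$@"; do
    set -- "$@" --data-urlencode "directory_connector_ids%5B%5D=$id"
    shift
  done
  curl -sS -G https://api.anthropic.com/v1/organizations/connectors \
      -H 'anthropic-version: 2026-10-21' \
      -H 'anthropic-beta: ce-connectors-2026-09-16' \
      -H "Authorization: Bearer $ANTHROPIC_API_KEY" \
      "$@"
}
```

For example, `list_connectors_from_listings mcpd_example1 mcpd_example2`, where both IDs are hypothetical.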

#### Headers

- `"anthropic-beta": array of AnthropicBeta`

  This endpoint is in beta: requests must send `ce-connectors-2026-09-16` in this header.

  - `string`

  - `"computer-use-2024-10-22"`

  - `"computer-use-2025-01-24"`

  - `"output-128k-2025-02-19"`

  - `"mcp-client-2025-04-04"`

  - `"mcp-client-2025-11-20"`

  - `"dev-full-thinking-2025-05-14"`

  - `"interleaved-thinking-2025-05-14"`

  - `"code-execution-2025-05-22"`

  - `"context-1m-2025-08-07"`

  - `"context-management-2025-06-27"`

  - `"model-context-window-exceeded-2025-08-26"`

  - `"fast-mode-2026-02-01"`

  - `"output-300k-2026-03-24"`

  - `"user-profiles-2026-03-24"`

  - `"user-profiles-2026-08-18"`

  - `"user-profiles-2026-09-04"`

  - `"advisor-tool-2026-03-01"`

  - `"managed-agents-2026-04-01"`

  - `"dreaming-2026-04-21"`

  - `"thinking-token-count-2026-05-13"`

  - `"server-side-fallback-2026-06-01"`

  - `"server-side-fallback-2026-07-01"`

  - `"fallback-credit-2026-06-01"`

  - `"fallback-credit-2026-07-01"`

  - `"agent-memory-2026-07-22"`

  - `"mid-conversation-tool-changes-2026-07-01"`

  - `"compact-2026-01-12"`

  - `"computer-use-2025-11-24"`

  - `"mcp-tunnels-2026-06-22"`

  - `"structured-outputs-2025-11-13"`

  - `"task-budgets-2026-03-13"`

  - `"thinking-display-updates-2026-08-18"`

  - `"mid-conversation-output-config-2026-07-01"`

  - `"thinking-binding-controls-2026-08-01"`

  - `"mid-conversation-system-clear-at-2026-08-21"`

  - `"compact-2026-09-04"`

  - `"inline-tools-2026-09-15"`

  - `"mcp-client-2026-09-15"`

  - `"ce-plugins-2026-09-01"`

  - `"spend-limit-reads-2026-09-26"`

  - `"telemetry-destinations-2026-08-11"`

  - `"webhooks-2026-10-07"`

  - `"admin-user-sign-out-2026-10-08"`

  - `"message-threads-2026-08-12"`

  - `"analytics-usage-cost-2026-08-24"`

  - `"experimental-claude-tag-2026-10-21"`

  - `"admin-ip-allowlist-2026-10-22"`

  - `"ce-claude-code-managed-settings-2026-10-06"`

  - `"ce-connectors-2026-09-16"`

  - `"ce-project-tags-2026-10-09"`

  - `"efs-2026-10-01"`

  - `"google-managed-data-controls-2026-09-01"`

  - `"mcp-client-2026-11-21"`

  - `"platform-efs-attestation-2026-11-05"`

  - `"resumption-2026-10-08"`

  - `"thinking-display-titles-2026-12-01"`

  - `"user-profiles-billing-2026-10-01"`

#### Returns

- `data: array of BetaConnector`

  - `type: "connector"`

    Object type. Always `connector`.

    default: connector

  - `id: string`

    Tagged ID of the connector (`mcpsrv_` prefix).

  - `created_at: string`

    RFC 3339 datetime string: when the organization added the connector.

    format: date-time

  - `created_by: BetaConnectorUserActor or BetaConnectorAPIActor or BetaConnectorSystemActor or null`

    Who added the connector: a `user_actor` for a member, an `api_actor` for an Admin API key, or a `system_actor` for an automated Anthropic process (see its `service`). Null when this is not known, which happens in two cases: the connector was added before 2026-07-01 UTC at the URL of one of the default connectors Anthropic adds to organizations, so either Anthropic or a member may have added it; or, rarely, it was added by an account that no longer exists. A `user_actor`'s `name` and `email_address` are null once the person has left the organization or deleted their account.

    - `BetaConnectorUserActor object`

      A member of the organization, by identity only: their user ID, name and
      email address.

      - `type: "user_actor"`

        Actor type. Always `user_actor`.

        default: user_actor

      - `email_address: string or null`

        The member's email address; null if the account was deleted.

      - `name: string or null`

        The member's full name; null if not set or the account was deleted.

      - `user_id: string`

        Tagged ID of the user (`user_` prefix).

    - `BetaConnectorAPIActor object`

      The Admin API key that acted, identified by its ID.

      - `type: "api_actor"`

        Actor type. Always `api_actor`.

        default: api_actor

      - `api_key_id: string`

        Tagged ID of the API key (`apikey_` prefix).

    - `BetaConnectorSystemActor object`

      An automated Anthropic process, acting without a member or an API key.

      - `type: "system_actor"`

        Actor type. Always `system_actor`.

        default: system_actor

      - `service: string or null`

        Which Anthropic process acted: `default-connectors`, which adds an organization's default connectors, or `connector-migration`, which turned the organization's earlier Google integrations (Gmail, Google Calendar, Google Drive) into connectors. Always set on a Connector.

  - `directory_connector: BetaDirectoryConnector or null`

    The directory listing the connector was added from; null for a custom connector.

    - `type: "directory_connector"`

      Object type. Always `directory_connector`.

      default: directory_connector

    - `id: string`

      Tagged ID of the directory listing (`mcpd_` prefix). The same for every organization; distinct from the `mcpsrv_` ID an organization's enabled connector has.

    - `description: string or null`

      The listing's one-line description; null when the listing gives none, or once delisted.

    - `directory_url: string or null`

      The listing's page in the connector directory on claude.ai; null when the listing has no page yet, or once delisted.

    - `name: string or null`

      The listing's display name as members see it; once delisted, the last name the directory gave it, or null.

    - `url: string or null`

      The origin (`scheme://host[:port]`) of the server's URL, never its path or query; null when the listing has no fixed URL (none, or one chosen at enable time), or once delisted.

  - `enabled: boolean`

    The owner's on/off switch: false exactly when `tool_policies` has a `*` entry of `blocked`.

  - `installation_source: "custom" or "directory"`

    `directory` when added from a directory listing, otherwise `custom`.

    - `"custom"`

    - `"directory"`

  - `managed_auth: boolean`

    Whether managed sign-in through the organization's identity provider is on.

  - `name: string or null`

    Display name; null when it cannot currently be read.

  - `tool_policies: array of BetaConnectorToolPolicy`

    The most permissive setting the owner lets members choose for each tool. A tool without an entry is unrestricted. The `*` entry comes first, followed by the other entries ordered by `tool_name`; each name appears once.

    - `max_permission: "allow" or "ask" or "blocked"`

      The most permissive setting a member may choose for the tool: `allow` (Claude calls it without asking), `ask` (the member approves each call) or `blocked` (the tool cannot be used).

      - `"allow"`

      - `"ask"`

      - `"blocked"`

    - `tool_name: string`

      The tool's name, or `*` for the connector-wide default.

  - `updated_at: string`

    RFC 3339 datetime string: when the connector's name, URL or other settings last changed. Setting a tool restriction alone does not change it.

    format: date-time

  - `updated_by: BetaConnectorUserActor or BetaConnectorAPIActor or null`

    Who last changed the connector's own settings; null until someone has, or when the last change was Anthropic's. A `user_actor`'s `name` and `email_address` follow the same rule as on `created_by`.

    - `BetaConnectorUserActor object`

      A member of the organization, by identity only: their user ID, name and
      email address.

    - `BetaConnectorAPIActor object`

      The Admin API key that acted, identified by its ID.

  - `url: string or null`

    The origin (`scheme://host[:port]`) of the connector's URL, never its path or query; null when the stored URL has no publishable origin.

- `next_page: string or null`

  Token to pass as `page` in the next request to retrieve the next page of data.
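
A minimal sketch of one way to read `tool_policies` for a single tool. The function name and input format are hypothetical. A `*` entry of `blocked` means the connector is switched off (`enabled` is false), so the helper prints `blocked`. Otherwise a tool's own entry applies first; the `*` default applies to tools without their own entry, then `allow` for an unrestricted tool.

```bash
# Hypothetical helper: print the max_permission that applies to tool $1.
# Reads "tool_name max_permission" lines on stdin (assumes no spaces in names).
max_permission_for() {
  tool=$1
  own=''
  default=''
  while read -r name permission; do
    if [ "$name" = '*' ]; then
      default=$permission
    elif [ "$name" = "$tool" ]; then
      own=$permission
    fi
  done
  # A "*" entry of blocked means the connector is switched off.
  if [ "$default" = 'blocked' ]; then
    echo 'blocked'
    return
  fi
  # Own entry, then the "*" default, then unrestricted.
  echo "${own:-${default:-allow}}"
}
```

With `jq` installed, `jq -r '.tool_policies[] | "\(.tool_name) \(.max_permission)"'` turns one connector object into this input format.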

#### Errors

Any method can also return the general [HTTP errors](https://platform.claude.com/docs/en/api/errors?sdk=http).

Each code below is the value of `error.details.error_code` in the response body.

- `too_many_connectors` (HTTP status 400)

  The organization has more connectors than this endpoint can list or, with the `enabled` filter, more connector tool restrictions than it can filter by. Retrying the same request will not help. The message says whether listing without `enabled` will succeed.
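
A minimal sketch of falling back to an unfiltered listing when the `enabled` filter triggers this error. The function names are hypothetical. Because the message format is not specified, the sketch does not parse it and simply tries once without the filter.

```bash
# Hypothetical helper: call List Connectors with any extra curl options.
fetch_connectors() {
  curl -sS -G https://api.anthropic.com/v1/organizations/connectors \
      -H 'anthropic-version: 2026-10-21' \
      -H 'anthropic-beta: ce-connectors-2026-09-16' \
      -H "Authorization: Bearer $ANTHROPIC_API_KEY" \
      "$@"
}

# Hypothetical helper: prefer the server-side filter, then fall back once.
list_enabled_connectors() {
  body=$(fetch_connectors --data-urlencode 'enabled=true') || return 1
  case "$body" in
    *'"error_code"'*'"too_many_connectors"'*)
      # Assumption: one unfiltered attempt is worthwhile; it may fail too.
      body=$(fetch_connectors) || return 1 ;;
  esac
  printf '%s\n' "$body"
}
```

After a fallback, the response can include disabled connectors, so the caller still needs to filter on each connector's `enabled` field.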

#### Example

```bash
curl https://api.anthropic.com/v1/organizations/connectors \
    -H 'anthropic-version: 2026-10-21' \
    -H 'anthropic-beta: ce-connectors-2026-09-16' \
    -H "Authorization: Bearer $ANTHROPIC_API_KEY"
```

##### Response (200)

```json
{
  "data": [
    {
      "id": "id",
      "created_at": "2019-12-27T18:11:19.117Z",
      "created_by": {
        "email_address": "email_address",
        "name": "name",
        "type": "user_actor",
        "user_id": "user_id"
      },
      "directory_connector": {
        "id": "id",
        "description": "description",
        "directory_url": "directory_url",
        "name": "name",
        "type": "directory_connector",
        "url": "url"
      },
      "enabled": true,
      "installation_source": "custom",
      "managed_auth": true,
      "name": "name",
      "tool_policies": [
        {
          "max_permission": "allow",
          "tool_name": "tool_name"
        }
      ],
      "type": "connector",
      "updated_at": "2019-12-27T18:11:19.117Z",
      "updated_by": {
        "email_address": "email_address",
        "name": "name",
        "type": "user_actor",
        "user_id": "user_id"
      },
      "url": "url"
    }
  ],
  "next_page": "next_page"
}
```

### Get Connector

**GET** `/v1/organizations/connectors/{connector_id}`

Retrieve one of the organization's Connectors by ID.

A connector the organization has removed returns `404`.

**Accepted credentials:** an Admin API key with the `read:connectors` or `read:org_audit` scope, or a Compliance Access Key with the `read:compliance_org_data` scope. The `read:compliance_org_data` scope is accepted only while the Compliance API is enabled.

Every request must include the beta header `anthropic-beta: ce-connectors-2026-09-16`. A request without it returns `404`, exactly as if the endpoint did not exist. The Connectors API is in beta and is available to Claude Enterprise organizations only. It is not available to Claude Platform (Claude Console) organizations, or to organizations with HIPAA readiness enabled.

#### Path parameters

- `connector_id: string`

  ID of the Connector (prefixed `mcpsrv_`).

#### Query parameters

- `organization_id: optional string`

  The organization to read, given as its UUID or its `org_`-prefixed ID; a value that is neither returns a 400. A `read:compliance_org_data` or `read:org_audit` key created for all of a parent organization's linked organizations can pass a child organization of that parent, to read it instead of the organization the key was created in. An organization that is not a child of the key's parent, or where the Connectors API is not available, returns a 404. Any other key may pass only its own organization's ID here; another organization returns a 404. A key with no organization of its own must always pass `organization_id`.
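
A minimal sketch of retrieving a connector, optionally from a child organization. The function name and the local prefix check are hypothetical additions; the check guards against passing a directory listing's `mcpd_` ID where a `mcpsrv_` ID is expected.

```bash
# Hypothetical helper: get connector $1, optionally from organization $2.
get_connector() {
  id=$1
  org=${2:-}
  # Hypothetical local check: connector IDs are prefixed mcpsrv_.
  case "$id" in
    mcpsrv_*) ;;
    *) echo "not a connector ID: $id" >&2; return 2 ;;
  esac
  # Send organization_id only when one was given.
  if [ -n "$org" ]; then
    set -- --data-urlencode "organization_id=$org"
  else
    set --
  fi
  curl -sS -G "https://api.anthropic.com/v1/organizations/connectors/$id" \
      -H 'anthropic-version: 2026-10-21' \
      -H 'anthropic-beta: ce-connectors-2026-09-16' \
      -H "Authorization: Bearer $ANTHROPIC_API_KEY" \
      "$@"
}
```

A `404` can mean the connector was removed, the beta header is missing, or `organization_id` names an organization the key cannot read, so it is worth ruling out the last two before treating the connector as gone.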

#### Headers

- `"anthropic-beta": array of AnthropicBeta`

  This endpoint is in beta: requests must send `ce-connectors-2026-09-16` in this header.

  - `string`

  - `"computer-use-2024-10-22"`

  - `"computer-use-2025-01-24"`

  - `"output-128k-2025-02-19"`

  - `"mcp-client-2025-04-04"`

  - `"mcp-client-2025-11-20"`

  - `"dev-full-thinking-2025-05-14"`

  - `"interleaved-thinking-2025-05-14"`

  - `"code-execution-2025-05-22"`

  - `"context-1m-2025-08-07"`

  - `"context-management-2025-06-27"`

  - `"model-context-window-exceeded-2025-08-26"`

  - `"fast-mode-2026-02-01"`

  - `"output-300k-2026-03-24"`

  - `"user-profiles-2026-03-24"`

  - `"user-profiles-2026-08-18"`

  - `"user-profiles-2026-09-04"`

  - `"advisor-tool-2026-03-01"`

  - `"managed-agents-2026-04-01"`

  - `"dreaming-2026-04-21"`

  - `"thinking-token-count-2026-05-13"`

  - `"server-side-fallback-2026-06-01"`

  - `"server-side-fallback-2026-07-01"`

  - `"fallback-credit-2026-06-01"`

  - `"fallback-credit-2026-07-01"`

  - `"agent-memory-2026-07-22"`

  - `"mid-conversation-tool-changes-2026-07-01"`

  - `"compact-2026-01-12"`

  - `"computer-use-2025-11-24"`

  - `"mcp-tunnels-2026-06-22"`

  - `"structured-outputs-2025-11-13"`

  - `"task-budgets-2026-03-13"`

  - `"thinking-display-updates-2026-08-18"`

  - `"mid-conversation-output-config-2026-07-01"`

  - `"thinking-binding-controls-2026-08-01"`

  - `"mid-conversation-system-clear-at-2026-08-21"`

  - `"compact-2026-09-04"`

  - `"inline-tools-2026-09-15"`

  - `"mcp-client-2026-09-15"`

  - `"ce-plugins-2026-09-01"`

  - `"spend-limit-reads-2026-09-26"`

  - `"telemetry-destinations-2026-08-11"`

  - `"webhooks-2026-10-07"`

  - `"admin-user-sign-out-2026-10-08"`

  - `"message-threads-2026-08-12"`

  - `"analytics-usage-cost-2026-08-24"`

  - `"experimental-claude-tag-2026-10-21"`

  - `"admin-ip-allowlist-2026-10-22"`

  - `"ce-claude-code-managed-settings-2026-10-06"`

  - `"ce-connectors-2026-09-16"`

  - `"ce-project-tags-2026-10-09"`

  - `"efs-2026-10-01"`

  - `"google-managed-data-controls-2026-09-01"`

  - `"mcp-client-2026-11-21"`

  - `"platform-efs-attestation-2026-11-05"`

  - `"resumption-2026-10-08"`

  - `"thinking-display-titles-2026-12-01"`

  - `"user-profiles-billing-2026-10-01"`

#### Returns

- `BetaConnector object`

  A remote MCP server the organization has added. `enabled` is false exactly when
  `tool_policies` has a `*` entry of `blocked`, and `installation_source` is
  `directory` exactly when `directory_connector` is set.

  - `type: "connector"`

    Object type. Always `connector`.

    default: connector

  - `id: string`

    Tagged ID of the connector (`mcpsrv_` prefix).

  - `created_at: string`

    RFC 3339 datetime string: when the organization added the connector.

    format: date-time

  - `created_by: BetaConnectorUserActor or BetaConnectorAPIActor or BetaConnectorSystemActor or null`

    Who added the connector: a `user_actor` for a member, an `api_actor` for an Admin API key, or a `system_actor` for an automated Anthropic process (see its `service`). Null when this is not known, which happens in two cases: the connector was added before 2026-07-01 UTC at the URL of one of the default connectors Anthropic adds to organizations, so either Anthropic or a member may have added it; or, rarely, it was added by an account that no longer exists. A `user_actor`'s `name` and `email_address` are null once the person has left the organization or deleted their account.

    - `BetaConnectorUserActor object`

      A member of the organization, by identity only: their user ID, name and
      email address.

      - `type: "user_actor"`

        Actor type. Always `user_actor`.

        default: user_actor

      - `email_address: string or null`

        The member's email address; null if the account was deleted.

      - `name: string or null`

        The member's full name; null if not set or the account was deleted.

      - `user_id: string`

        Tagged ID of the user (`user_` prefix).

    - `BetaConnectorAPIActor object`

      The Admin API key that acted, identified by its ID.

      - `type: "api_actor"`

        Actor type. Always `api_actor`.

        default: api_actor

      - `api_key_id: string`

        Tagged ID of the API key (`apikey_` prefix).

    - `BetaConnectorSystemActor object`

      An automated Anthropic process, acting without a member or an API key.

      - `type: "system_actor"`

        Actor type. Always `system_actor`.

        default: system_actor

      - `service: string or null`

        Which Anthropic process acted: `default-connectors`, which adds an organization's default connectors, or `connector-migration`, which turned the organization's earlier Google integrations (Gmail, Google Calendar, Google Drive) into connectors. Always set on a Connector.

  - `directory_connector: BetaDirectoryConnector or null`

    The directory listing the connector was added from; null for a custom connector.

    - `type: "directory_connector"`

      Object type. Always `directory_connector`.

      default: directory_connector

    - `id: string`

      Tagged ID of the directory listing (`mcpd_` prefix). The same for every organization; distinct from the `mcpsrv_` ID an organization's enabled connector has.

    - `description: string or null`

      The listing's one-line description; null when the listing gives none, or once delisted.

    - `directory_url: string or null`

      The listing's page in the connector directory on claude.ai; null when the listing has no page yet, or once delisted.

    - `name: string or null`

      The listing's display name as members see it. Once the directory no longer lists the connector, this is the last name the directory gave it, or null.

    - `url: string or null`

      The origin (`scheme://host[:port]`) of the server's URL, never its path or query; null when the listing has no fixed URL (none, or one chosen at enable time), or once delisted.

  - `enabled: boolean`

    The owner's on/off switch: `false` if and only if `tool_policies` has a `*` entry whose `max_permission` is `blocked`.

  - `installation_source: "custom" or "directory"`

    `directory` when added from a directory listing, otherwise `custom`.

    - `"custom"`

    - `"directory"`

  - `managed_auth: boolean`

    Whether managed sign-in through the organization's identity provider is on.

  - `name: string or null`

    Display name; null when it cannot currently be read.

  - `tool_policies: array of BetaConnectorToolPolicy`

    The most permissive setting the owner lets members choose for each tool. A tool without an entry is unrestricted. The `*` entry comes first, followed by entries ordered by `tool_name`, each name appearing once.

    - `max_permission: "allow" or "ask" or "blocked"`

      The most permissive setting a member may choose for the tool: `allow` (Claude calls it without asking), `ask` (the member approves each call) or `blocked` (the tool cannot be used).

      - `"allow"`

      - `"ask"`

      - `"blocked"`

    - `tool_name: string`

      The tool's name, or `*` for the connector-wide default.

  - `updated_at: string`

    RFC 3339 datetime string: when the connector's name, URL or other settings last changed. Setting a tool restriction alone does not change it.

    format: date-time

  - `updated_by: BetaConnectorUserActor or BetaConnectorAPIActor or null`

    Who last changed the connector's own settings; null until someone changes them, or when Anthropic made the last change. A `user_actor`'s `name` and `email_address` follow the same rule as on `created_by`.

    - `BetaConnectorUserActor object`

      A member of the organization, by identity only: their user ID, name and
      email address.

    - `BetaConnectorAPIActor object`

      The Admin API key that acted, identified by its ID.

  - `url: string or null`

    The origin (`scheme://host[:port]`) of the connector's URL, never its path or query; null when the stored URL has no publishable origin.
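
A minimal sketch of reading `enabled` and `tool_policies` together to find the limit on one tool. It assumes `jq` is installed and that a tool's own entry takes precedence over the `*` default; the helper name `tool_cap` and the output word `unrestricted` are hypothetical.

```bash
# tool_cap (hypothetical helper): reads a Connector object on stdin and prints
# the most permissive setting a member may choose for the tool named in $1.
tool_cap() {
  jq -r --arg tool "$1" '
    (.tool_policies | map({key: .tool_name, value: .max_permission}) | from_entries) as $caps
    | if (.enabled | not) then "blocked"
      # Assumption: an entry for the tool itself overrides the "*" default.
      else ($caps[$tool] // $caps["*"] // "unrestricted")
      end'
}
```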

#### Example

```bash
curl "https://api.anthropic.com/v1/organizations/connectors/$CONNECTOR_ID" \
    -H 'anthropic-version: 2026-10-21' \
    -H 'anthropic-beta: ce-connectors-2026-09-16' \
    -H "Authorization: Bearer $ANTHROPIC_API_KEY"
```

##### Response (200)

```json
{
  "id": "id",
  "created_at": "2019-12-27T18:11:19.117Z",
  "created_by": {
    "email_address": "email_address",
    "name": "name",
    "type": "user_actor",
    "user_id": "user_id"
  },
  "directory_connector": {
    "id": "id",
    "description": "description",
    "directory_url": "directory_url",
    "name": "name",
    "type": "directory_connector",
    "url": "url"
  },
  "enabled": true,
  "installation_source": "custom",
  "managed_auth": true,
  "name": "name",
  "tool_policies": [
    {
      "max_permission": "allow",
      "tool_name": "tool_name"
    }
  ],
  "type": "connector",
  "updated_at": "2019-12-27T18:11:19.117Z",
  "updated_by": {
    "email_address": "email_address",
    "name": "name",
    "type": "user_actor",
    "user_id": "user_id"
  },
  "url": "url"
}
```
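
Because `created_by` can be any of three actor types or null, a client needs a branch for each. One possible way to turn it into a display label, assuming `jq` is installed; the helper name `describe_creator` and the label wording are hypothetical.

```bash
# describe_creator (hypothetical helper): reads a Connector object on stdin
# and prints a label for whoever added it.
describe_creator() {
  jq -r '
    .created_by as $a
    | if $a == null then "unknown"
      # name and email_address can be null, so fall back to the user ID.
      elif $a.type == "user_actor" then ($a.name // $a.email_address // $a.user_id)
      elif $a.type == "api_actor" then "API key " + $a.api_key_id
      else "Anthropic (" + $a.service + ")"
      end'
}
```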

## Organization › Connectors › RBAC Roles

### List Connector RBAC Roles

**GET** `/v1/organizations/connectors/{connector_id}/rbac_roles`

List what each of the organization's RBAC Roles grants for one Connector.

There is one entry per RBAC Role the organization has, whether or not the role grants
the connector, in the order the List RBAC Roles endpoint returns the roles. RBAC Roles
limit only members whose organization role is `managed`. Such a member may use the
connector when any RBAC Role they hold grants it, and the Connector's `enabled` switch
and `tool_policies` still apply. An organization with no RBAC Roles gets an empty
list. Read a role's `display_name` with the Get RBAC Role endpoint, which needs its
own scopes.
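
The access rule above can be sketched as a small decision function. This is a client-side model of the description, not the server's logic: `connector_access` and its output words are hypothetical, it assumes `custom` counts as a grant, and it leaves per-tool `tool_policies` limits out.

```bash
# connector_access (hypothetical helper)
# $1: the member's organization role, $2: the Connector's "enabled" value,
# remaining arguments: the "permission" of each RBAC Role the member holds.
connector_access() {
  local org_role="$1" enabled="$2" permission result="not_granted"
  shift 2
  if [ "$enabled" != "true" ]; then
    echo "not_granted"   # the owner's switch applies regardless of roles
    return
  fi
  if [ "$org_role" != "managed" ]; then
    echo "granted"       # RBAC Roles limit only managed members
    return
  fi
  for permission in "$@"; do
    case "$permission" in
      allow|ask|custom) echo "granted"; return ;;  # assumption: custom is a grant
      unknown) result="undetermined" ;;            # unknown is not blocked
    esac
  done
  echo "$result"
}
```

For example, `connector_access managed true blocked ask` prints `granted`, because one granting role is enough.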

An entry's `permission` is `unknown` when this endpoint did not determine that role's
access, because the role holds more permissions than this endpoint reads or was no
longer found when its permissions were read. Do not read `unknown` as `blocked`. Read
the page again, and if the value persists, list that role's permissions with the List
RBAC Role Permissions endpoint, which needs one of its own scopes, such as
`read:org_audit`.
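
A minimal sketch of that re-read, covering the first page only. It assumes `jq` is installed and that one extra read is enough; the helper name `persistent_unknown_roles` is hypothetical.

```bash
# persistent_unknown_roles (hypothetical helper): prints the IDs of roles whose
# permission is "unknown" on a second read of the first page for connector $1.
persistent_unknown_roles() {
  local url="https://api.anthropic.com/v1/organizations/connectors/$1/rbac_roles"
  local attempt body ids
  for attempt in 1 2; do   # assumption: one retry
    body=$(curl -sS --fail "$url" \
      -H 'anthropic-version: 2026-10-21' \
      -H 'anthropic-beta: ce-connectors-2026-09-16' \
      -H "Authorization: Bearer $ANTHROPIC_API_KEY") || return 1
    ids=$(printf '%s\n' "$body" |
      jq -r '.data[] | select(.permission == "unknown") | .rbac_role_id')
    if [ -z "$ids" ]; then
      return 0   # every role was determined
    fi
  done
  printf '%s\n' "$ids"
}
```

Any ID it prints is a role to look up with the List RBAC Role Permissions endpoint.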

**Accepted credentials:** an Admin API key with the `read:connectors` or `read:org_audit` scope, or a Compliance Access Key with the `read:compliance_org_data` scope. The `read:compliance_org_data` scope is accepted only while the Compliance API is enabled.

Every request must include the beta header `anthropic-beta: ce-connectors-2026-09-16`. A request without it returns `404`, exactly as if the endpoint did not exist. The Connectors API is in beta and is available to Claude Enterprise organizations only. It is not available to Claude Platform (Claude Console) organizations, or to organizations with HIPAA readiness enabled.

#### Path parameters

- `connector_id: string`

  ID of the Connector (prefixed `mcpsrv_`).

#### Query parameters

- `limit: optional number`

  Page size; default 20, max 100.

  default: 20, minimum: 1, maximum: 100

- `organization_id: optional string`

  The organization to read, given as its UUID or its `org_`-prefixed ID; a value that is neither returns a 400. A `read:compliance_org_data` or `read:org_audit` key created for all of a parent organization's linked organizations may pass a child organization of that parent to read it instead of the organization the key was created in; an organization that is not a child of the key's parent, or where the Connectors API is not available, returns a 404. Any other key may pass only its own organization's ID here; another organization returns a 404. A key with no organization of its own must always pass `organization_id`.

- `page: optional string`

  Opaque cursor from a previous response's `next_page`.
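
As a sketch of passing these parameters, the function below reads a child organization's roles at the maximum page size. It assumes the key was created for all of a parent organization's linked organizations; the helper name `list_child_org_roles` is hypothetical.

```bash
# list_child_org_roles (hypothetical helper)
# $1: connector ID (mcpsrv_ prefix), $2: child organization UUID or org_ ID.
list_child_org_roles() {
  # -G sends the --data-urlencode values as query parameters on a GET request.
  curl -sS --fail -G \
    "https://api.anthropic.com/v1/organizations/connectors/$1/rbac_roles" \
    -H 'anthropic-version: 2026-10-21' \
    -H 'anthropic-beta: ce-connectors-2026-09-16' \
    -H "Authorization: Bearer $ANTHROPIC_API_KEY" \
    --data-urlencode "organization_id=$2" \
    --data-urlencode 'limit=100'
}
```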

#### Headers

- `"anthropic-beta": array of AnthropicBeta`

  This endpoint is in beta: requests must send `ce-connectors-2026-09-16` in this header.

  - `string`

  - `"computer-use-2024-10-22"`

  - `"computer-use-2025-01-24"`

  - `"output-128k-2025-02-19"`

  - `"mcp-client-2025-04-04"`

  - `"mcp-client-2025-11-20"`

  - `"dev-full-thinking-2025-05-14"`

  - `"interleaved-thinking-2025-05-14"`

  - `"code-execution-2025-05-22"`

  - `"context-1m-2025-08-07"`

  - `"context-management-2025-06-27"`

  - `"model-context-window-exceeded-2025-08-26"`

  - `"fast-mode-2026-02-01"`

  - `"output-300k-2026-03-24"`

  - `"user-profiles-2026-03-24"`

  - `"user-profiles-2026-08-18"`

  - `"user-profiles-2026-09-04"`

  - `"advisor-tool-2026-03-01"`

  - `"managed-agents-2026-04-01"`

  - `"dreaming-2026-04-21"`

  - `"thinking-token-count-2026-05-13"`

  - `"server-side-fallback-2026-06-01"`

  - `"server-side-fallback-2026-07-01"`

  - `"fallback-credit-2026-06-01"`

  - `"fallback-credit-2026-07-01"`

  - `"agent-memory-2026-07-22"`

  - `"mid-conversation-tool-changes-2026-07-01"`

  - `"compact-2026-01-12"`

  - `"computer-use-2025-11-24"`

  - `"mcp-tunnels-2026-06-22"`

  - `"structured-outputs-2025-11-13"`

  - `"task-budgets-2026-03-13"`

  - `"thinking-display-updates-2026-08-18"`

  - `"mid-conversation-output-config-2026-07-01"`

  - `"thinking-binding-controls-2026-08-01"`

  - `"mid-conversation-system-clear-at-2026-08-21"`

  - `"compact-2026-09-04"`

  - `"inline-tools-2026-09-15"`

  - `"mcp-client-2026-09-15"`

  - `"ce-plugins-2026-09-01"`

  - `"spend-limit-reads-2026-09-26"`

  - `"telemetry-destinations-2026-08-11"`

  - `"webhooks-2026-10-07"`

  - `"admin-user-sign-out-2026-10-08"`

  - `"message-threads-2026-08-12"`

  - `"analytics-usage-cost-2026-08-24"`

  - `"experimental-claude-tag-2026-10-21"`

  - `"admin-ip-allowlist-2026-10-22"`

  - `"ce-claude-code-managed-settings-2026-10-06"`

  - `"ce-connectors-2026-09-16"`

  - `"ce-project-tags-2026-10-09"`

  - `"efs-2026-10-01"`

  - `"google-managed-data-controls-2026-09-01"`

  - `"mcp-client-2026-11-21"`

  - `"platform-efs-attestation-2026-11-05"`

  - `"resumption-2026-10-08"`

  - `"thinking-display-titles-2026-12-01"`

  - `"user-profiles-billing-2026-10-01"`

#### Returns

- `data: array of BetaConnectorRBACRole`

  - `type: "connector_rbac_role"`

    Object type. Always `connector_rbac_role`.

    default: connector_rbac_role

  - `connector_id: string`

    Tagged ID of the connector (`mcpsrv_` prefix).

  - `granted_via: "all_connectors" or "connector" or null`

    Where the role's grant exists, not which grant set the level: `connector` when the role has a tool-access grant on this connector or one of its tools, `all_connectors` when only the role's grant on all connectors covers it, and null when `permission` is `blocked` or `unknown`.

    - `"all_connectors"`

    - `"connector"`

  - `permission: "allow" or "ask" or "blocked" or 2 more`

    What the role grants for the connector: `allow` (members need not approve each tool call), `ask` (members approve tool calls), `blocked` (the role does not grant the connector), `custom` (the role grants some of the connector's tools individually) or `unknown` (this endpoint did not read the role's grants). A role is `unknown` when it holds more permissions than this endpoint reads or was no longer found when its grants were read; list its grants with the List RBAC Role Permissions endpoint.

    - `"allow"`

    - `"ask"`

    - `"blocked"`

    - `"custom"`

    - `"unknown"`

  - `rbac_role_id: string`

    Tagged ID of the RBAC Role (`rbac_role_` prefix), as the RBAC Roles endpoints list it.

- `next_page: string or null`

  Token to provide as `page` in the subsequent request to retrieve the next page of data.
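
A minimal pagination sketch that passes each `next_page` back as `page`. It assumes `jq` is installed and that a null `next_page` marks the last page; the helper name `list_all_roles` is hypothetical.

```bash
# list_all_roles (hypothetical helper): prints every entry for connector $1,
# one JSON object per line.
list_all_roles() {
  local url="https://api.anthropic.com/v1/organizations/connectors/$1/rbac_roles"
  local page="" body
  while :; do
    # The page parameter is added only when a cursor is set.
    body=$(curl -sS --fail -G "$url" \
      -H 'anthropic-version: 2026-10-21' \
      -H 'anthropic-beta: ce-connectors-2026-09-16' \
      -H "Authorization: Bearer $ANTHROPIC_API_KEY" \
      --data-urlencode 'limit=100' \
      ${page:+--data-urlencode "page=$page"}) || return 1
    printf '%s\n' "$body" | jq -c '.data[]'
    # Assumption: a null next_page means there are no more pages.
    page=$(printf '%s\n' "$body" | jq -r '.next_page // empty')
    [ -n "$page" ] || break
  done
}
```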

#### Example

```bash
curl "https://api.anthropic.com/v1/organizations/connectors/$CONNECTOR_ID/rbac_roles" \
    -H 'anthropic-version: 2026-10-21' \
    -H 'anthropic-beta: ce-connectors-2026-09-16' \
    -H "Authorization: Bearer $ANTHROPIC_API_KEY"
```

##### Response (200)

```json
{
  "data": [
    {
      "connector_id": "connector_id",
      "granted_via": "all_connectors",
      "permission": "allow",
      "rbac_role_id": "rbac_role_id",
      "type": "connector_rbac_role"
    }
  ],
  "next_page": "next_page"
}
```

## Organization › Connector Requests

### List Connector Requests

**GET** `/v1/organizations/connector_requests`

List the organization's Connector Requests, the most recently requested first.

A Connector Request gathers the requests that the organization's members make, in
claude.ai's connector directory, for one connector. There is one per directory connector
that a current member has asked for, identified by `directory_connector.id`, with no ID
of its own. Its `status` is `pending` while any member is waiting for a decision, and
otherwise reports the most recent decision, made through this API or by an owner in
claude.ai. When a member asks again after a decision, the same Connector Request
returns to `pending`. Only current members' requests count: when a member leaves,
their requests stop counting, and a Connector Request with no requester left is no
longer returned.
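
The `status` rules above can be modeled roughly as follows. This is an illustration of the description, not the server's implementation; `request_status`, its inputs and the output `not_returned` are hypothetical.

```bash
# request_status (hypothetical model)
# $1: current members who have asked, $2: how many of them are still waiting,
# $3: the most recent decision (approved or denied).
request_status() {
  local requesters="$1" waiting="$2" last_decision="$3"
  if [ "$requesters" -eq 0 ]; then
    echo "not_returned"     # no current requester is left
  elif [ "$waiting" -gt 0 ]; then
    echo "pending"          # also covers a member asking again after a decision
  else
    echo "$last_decision"
  fi
}
```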

Filters combine, and apply again on every page, so a Connector Request decided while
you page through `status[]=pending` drops out of later pages, and one asked for again
while you page can appear twice or be skipped. A recent decision or block change,
made through this API or in claude.ai, may not show in reads right away.
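
One way to handle duplicates is to collapse the collected entries by `directory_connector.id`. This sketch assumes `jq` is installed and that timestamps share one UTC format, so they compare correctly as strings; the helper name `dedupe_requests` is hypothetical.

```bash
# dedupe_requests (hypothetical helper): reads Connector Request objects on
# stdin and prints one per directory connector, keeping the latest request.
dedupe_requests() {
  # Assumption: latest_requested_at values are comparable as strings.
  jq -s -c 'group_by(.directory_connector.id) | map(max_by(.latest_requested_at)) | .[]'
}
```

This removes repeats only; an entry skipped while paging still needs another pass through the list.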

**Accepted credentials:** an Admin API key with the `read:connectors` or `read:org_audit` scope, or a Compliance Access Key with the `read:compliance_org_data` scope. The `read:compliance_org_data` scope is accepted only while the Compliance API is enabled.

Every request must include the beta header `anthropic-beta: ce-connectors-2026-09-16`. A request without it returns `404`, exactly as if the endpoint did not exist. The Connectors API is in beta and is available to Claude Enterprise organizations only. It is not available to Claude Platform (Claude Console) organizations, or to organizations with HIPAA readiness enabled.

#### Query parameters

- `"actor_ids[]": optional array of string`

  Only the Connector Requests these members asked for (user IDs, prefixed `user_`); at most 100.

- `"directory_connector_ids[]": optional array of string`

  Only the Connector Requests for these directory connectors (prefixed `mcpd_`); at most 100.

- `limit: optional number`

  Page size; default 20, max 100.

  default: 20, minimum: 1, maximum: 100

- `organization_id: optional string`

  The organization to read, given as its UUID or its `org_`-prefixed ID; a value that is neither returns a 400. A `read:compliance_org_data` or `read:org_audit` key created for all of a parent organization's linked organizations may pass a child organization of that parent to read it instead of the organization the key was created in; an organization that is not a child of the key's parent, or where the Connectors API is not available, returns a 404. Any other key may pass only its own organization's ID here; another organization returns a 404. A key with no organization of its own must always pass `organization_id`.

- `page: optional string`

  Opaque cursor from a previous response's `next_page`.

- `"status[]": optional array of BetaConnectorRequestStatus`

  Only Connector Requests with these statuses. Omit for all.

  - `"approved"`

  - `"denied"`

  - `"pending"`
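
A sketch of combining two filters to list the pending requests of specific members. It assumes an array parameter is sent by repeating its name once per value; the helper name `pending_requests_from` is hypothetical.

```bash
# pending_requests_from (hypothetical helper): arguments are user IDs (user_ prefix).
pending_requests_from() {
  local id
  if [ "$#" -gt 100 ]; then
    echo "at most 100 actor IDs are accepted" >&2
    return 1
  fi
  # Replace each ID in "$@" with a curl option pair. %5B%5D is "[]" encoded.
  # Assumption: array values are sent as repeated parameters.
  for id in "$@"; do
    set -- "$@" --data-urlencode "actor_ids%5B%5D=$id"
    shift
  done
  curl -sS --fail -G 'https://api.anthropic.com/v1/organizations/connector_requests' \
    -H 'anthropic-version: 2026-10-21' \
    -H 'anthropic-beta: ce-connectors-2026-09-16' \
    -H "Authorization: Bearer $ANTHROPIC_API_KEY" \
    --data-urlencode 'status%5B%5D=pending' \
    "$@"
}
```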

#### Headers

- `"anthropic-beta": array of AnthropicBeta`

  This endpoint is in beta: requests must send `ce-connectors-2026-09-16` in this header.

  - `string`

  - `"computer-use-2024-10-22"`

  - `"computer-use-2025-01-24"`

  - `"output-128k-2025-02-19"`

  - `"mcp-client-2025-04-04"`

  - `"mcp-client-2025-11-20"`

  - `"dev-full-thinking-2025-05-14"`

  - `"interleaved-thinking-2025-05-14"`

  - `"code-execution-2025-05-22"`

  - `"context-1m-2025-08-07"`

  - `"context-management-2025-06-27"`

  - `"model-context-window-exceeded-2025-08-26"`

  - `"fast-mode-2026-02-01"`

  - `"output-300k-2026-03-24"`

  - `"user-profiles-2026-03-24"`

  - `"user-profiles-2026-08-18"`

  - `"user-profiles-2026-09-04"`

  - `"advisor-tool-2026-03-01"`

  - `"managed-agents-2026-04-01"`

  - `"dreaming-2026-04-21"`

  - `"thinking-token-count-2026-05-13"`

  - `"server-side-fallback-2026-06-01"`

  - `"server-side-fallback-2026-07-01"`

  - `"fallback-credit-2026-06-01"`

  - `"fallback-credit-2026-07-01"`

  - `"agent-memory-2026-07-22"`

  - `"mid-conversation-tool-changes-2026-07-01"`

  - `"compact-2026-01-12"`

  - `"computer-use-2025-11-24"`

  - `"mcp-tunnels-2026-06-22"`

  - `"structured-outputs-2025-11-13"`

  - `"task-budgets-2026-03-13"`

  - `"thinking-display-updates-2026-08-18"`

  - `"mid-conversation-output-config-2026-07-01"`

  - `"thinking-binding-controls-2026-08-01"`

  - `"mid-conversation-system-clear-at-2026-08-21"`

  - `"compact-2026-09-04"`

  - `"inline-tools-2026-09-15"`

  - `"mcp-client-2026-09-15"`

  - `"ce-plugins-2026-09-01"`

  - `"spend-limit-reads-2026-09-26"`

  - `"telemetry-destinations-2026-08-11"`

  - `"webhooks-2026-10-07"`

  - `"admin-user-sign-out-2026-10-08"`

  - `"message-threads-2026-08-12"`

  - `"analytics-usage-cost-2026-08-24"`

  - `"experimental-claude-tag-2026-10-21"`

  - `"admin-ip-allowlist-2026-10-22"`

  - `"ce-claude-code-managed-settings-2026-10-06"`

  - `"ce-connectors-2026-09-16"`

  - `"ce-project-tags-2026-10-09"`

  - `"efs-2026-10-01"`

  - `"google-managed-data-controls-2026-09-01"`

  - `"mcp-client-2026-11-21"`

  - `"platform-efs-attestation-2026-11-05"`

  - `"resumption-2026-10-08"`

  - `"thinking-display-titles-2026-12-01"`

  - `"user-profiles-billing-2026-10-01"`

#### Returns

- `data: array of BetaConnectorRequest`

  - `type: "connector_request"`

    Object type. Always `connector_request`.

    default: connector_request

  - `blocked: boolean`

    Whether a Connector Request Block is set on the connector, so that members cannot ask for it.

  - `connector_id: string or null`

    ID of the organization's Connector for this listing (prefixed `mcpsrv_`), however it was added; null while the organization has none, including after it removed one.

  - `created_at: string`

    RFC 3339 datetime string: when the earliest of its current requesters asked.

    format: date-time

  - `directory_connector: BetaDirectoryConnector`

    The directory connector the members asked for.

    - `type: "directory_connector"`

      Object type. Always `directory_connector`.

      default: directory_connector

    - `id: string`

      Tagged ID of the directory listing (`mcpd_` prefix). The same for every organization; distinct from the `mcpsrv_` ID an organization's enabled connector has.

    - `description: string or null`

      The listing's one-line description; null when the listing gives none, or once delisted.

    - `directory_url: string or null`

      The listing's page in the connector directory on claude.ai; null when the listing has no page yet, or once delisted.

    - `name: string or null`

      The listing's display name as members see it. Once the directory no longer lists the connector, this is the last name the directory gave it, or null.

    - `url: string or null`

      The origin (`scheme://host[:port]`) of the server's URL, never its path or query; null when the listing has no fixed URL (none, or one chosen at enable time), or once delisted.

  - `latest_requested_at: string`

    RFC 3339 datetime string: when a member most recently asked.

    format: date-time

  - `resolution_id: string or null`

    Identifies the decision that `status` reports (prefixed `rsln_`); every requester that decision answered carries the same value. It is null while `pending`, or when that decision was made before decisions had identifiers.

  - `resolved_at: string or null`

    RFC 3339 datetime string: when the decision that `status` reports was made; null while `pending`.

    format: date-time

  - `resolved_by: BetaConnectorRequestResolvedBy or null`

    Who made the decision that `status` reports: an `api_actor` for an Admin API key, named even after the key is deleted, or a `user_actor` for an owner in claude.ai. It is null while `pending`, when the deciding owner has left the organization or deleted their account, or when Anthropic enabled the connector.

    - `BetaConnectorUserActor object`

      A member of the organization, by identity only: their user ID, name and
      email address.

      - `type: "user_actor"`

        Actor type. Always `user_actor`.

        default: user_actor

      - `email_address: string or null`

        The member's email address; null if the account was deleted.

      - `name: string or null`

        The member's full name; null if not set or the account was deleted.

      - `user_id: string`

        Tagged ID of the user (`user_` prefix).

    - `BetaConnectorAPIActor object`

      The Admin API key that acted, identified by its ID.

      - `type: "api_actor"`

        Actor type. Always `api_actor`.

        default: api_actor

      - `api_key_id: string`

        Tagged ID of the API key (`apikey_` prefix).

  - `status: BetaConnectorRequestStatus`

    `pending` while any member is waiting for a decision; otherwise the most recent decision, `approved` or `denied`, whether made through this API or in claude.ai. It reports the requests, not whether the connector is enabled now.

    - `"approved"`

    - `"denied"`

    - `"pending"`

- `next_page: string or null`

  Token to provide as `page` in the subsequent request to retrieve the next page of data.

#### Errors

Any method can also return the general [HTTP errors](https://platform.claude.com/docs/en/api/errors?sdk=http).

Each code below is the value of `error.details.error_code` in the response body.

- `too_many_connector_requests` (HTTP status 400)

  There are more connector requests than this endpoint can read in one call, and retrying will not help. The message says which filter, if any, narrows the call.
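
A minimal sketch of detecting this error so that a client does not retry it. It assumes `jq` is installed and that the message is in `error.message`; the helper name `explain_list_error` and its output text are hypothetical.

```bash
# explain_list_error (hypothetical helper): reads an error response body on stdin.
explain_list_error() {
  jq -r '
    if .error.details.error_code == "too_many_connector_requests"
    # Assumption: the human-readable message is in error.message.
    then "do not retry: " + .error.message
    else "general HTTP error"
    end'
}
```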

#### Example

```bash
curl https://api.anthropic.com/v1/organizations/connector_requests \
    -H 'anthropic-version: 2026-10-21' \
    -H 'anthropic-beta: ce-connectors-2026-09-16' \
    -H "Authorization: Bearer $ANTHROPIC_API_KEY"
```

##### Response (200)

```json
{
  "data": [
    {
      "blocked": true,
      "connector_id": "connector_id",
      "created_at": "2019-12-27T18:11:19.117Z",
      "directory_connector": {
        "id": "id",
        "description": "description",
        "directory_url": "directory_url",
        "name": "name",
        "type": "directory_connector",
        "url": "url"
      },
      "latest_requested_at": "2019-12-27T18:11:19.117Z",
      "resolution_id": "resolution_id",
      "resolved_at": "2019-12-27T18:11:19.117Z",
      "resolved_by": {
        "email_address": "email_address",
        "name": "name",
        "type": "user_actor",
        "user_id": "user_id"
      },
      "status": "approved",
      "type": "connector_request"
    }
  ],
  "next_page": "next_page"
}
```

### Get Connector Request

**GET** `/v1/organizations/connector_requests/{directory_connector_id}`

Retrieve the organization's Connector Request for one directory connector.

Returns `404` when no current member of the organization has asked for the connector.
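
A sketch of treating that `404` as an expected outcome rather than a failure. The helper name `get_connector_request` and its exit codes are hypothetical. A missing beta header also returns `404`, so the sketch always sends it.

```bash
# get_connector_request (hypothetical helper): $1 is a directory connector ID.
# Exit codes (assumed convention): 0 found, 2 not found, 1 any other failure.
get_connector_request() {
  local response code
  # -w appends the HTTP status code as the last line of the output.
  response=$(curl -sS -w '\n%{http_code}' \
    "https://api.anthropic.com/v1/organizations/connector_requests/$1" \
    -H 'anthropic-version: 2026-10-21' \
    -H 'anthropic-beta: ce-connectors-2026-09-16' \
    -H "Authorization: Bearer $ANTHROPIC_API_KEY") || return 1
  code=$(printf '%s\n' "$response" | tail -n 1)
  case "$code" in
    200) printf '%s\n' "$response" | sed '$d' ;;  # print the body only
    404) return 2 ;;
    *) printf '%s\n' "$response" >&2; return 1 ;;
  esac
}
```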

**Accepted credentials:** an Admin API key with the `read:connectors` or `read:org_audit` scope, or a Compliance Access Key with the `read:compliance_org_data` scope. The `read:compliance_org_data` scope is accepted only while the Compliance API is enabled.

Every request must include the beta header `anthropic-beta: ce-connectors-2026-09-16`. A request without it returns `404`, exactly as if the endpoint did not exist. The Connectors API is in beta and is available to Claude Enterprise organizations only. It is not available to Claude Platform (Claude Console) organizations, or to organizations with HIPAA readiness enabled.

#### Path parameters

- `directory_connector_id: string`

  ID of the connector's listing in the connector directory (prefixed `mcpd_`), the same ID as `directory_connector.id` on Connector Requests and Connector Request Blocks.

#### Query parameters

- `organization_id: optional string`

  The organization to read, given as its UUID or its `org_`-prefixed ID; a value that is neither returns a 400. A `read:compliance_org_data` or `read:org_audit` key created for all of a parent organization's linked organizations may pass a child organization of that parent to read it instead of the organization the key was created in; an organization that is not a child of the key's parent, or where the Connectors API is not available, returns a 404. Any other key may pass only its own organization's ID here; another organization returns a 404. A key with no organization of its own must always pass `organization_id`.

#### Headers

- `"anthropic-beta": array of AnthropicBeta`

  This endpoint is in beta: requests must send `ce-connectors-2026-09-16` in this header.

  - `string`

  - `"computer-use-2024-10-22"`

  - `"computer-use-2025-01-24"`

  - `"output-128k-2025-02-19"`

  - `"mcp-client-2025-04-04"`

  - `"mcp-client-2025-11-20"`

  - `"dev-full-thinking-2025-05-14"`

  - `"interleaved-thinking-2025-05-14"`

  - `"code-execution-2025-05-22"`

  - `"context-1m-2025-08-07"`

  - `"context-management-2025-06-27"`

  - `"model-context-window-exceeded-2025-08-26"`

  - `"fast-mode-2026-02-01"`

  - `"output-300k-2026-03-24"`

  - `"user-profiles-2026-03-24"`

  - `"user-profiles-2026-08-18"`

  - `"user-profiles-2026-09-04"`

  - `"advisor-tool-2026-03-01"`

  - `"managed-agents-2026-04-01"`

  - `"dreaming-2026-04-21"`

  - `"thinking-token-count-2026-05-13"`

  - `"server-side-fallback-2026-06-01"`

  - `"server-side-fallback-2026-07-01"`

  - `"fallback-credit-2026-06-01"`

  - `"fallback-credit-2026-07-01"`

  - `"agent-memory-2026-07-22"`

  - `"mid-conversation-tool-changes-2026-07-01"`

  - `"compact-2026-01-12"`

  - `"computer-use-2025-11-24"`

  - `"mcp-tunnels-2026-06-22"`

  - `"structured-outputs-2025-11-13"`

  - `"task-budgets-2026-03-13"`

  - `"thinking-display-updates-2026-08-18"`

  - `"mid-conversation-output-config-2026-07-01"`

  - `"thinking-binding-controls-2026-08-01"`

  - `"mid-conversation-system-clear-at-2026-08-21"`

  - `"compact-2026-09-04"`

  - `"inline-tools-2026-09-15"`

  - `"mcp-client-2026-09-15"`

  - `"ce-plugins-2026-09-01"`

  - `"spend-limit-reads-2026-09-26"`

  - `"telemetry-destinations-2026-08-11"`

  - `"webhooks-2026-10-07"`

  - `"admin-user-sign-out-2026-10-08"`

  - `"message-threads-2026-08-12"`

  - `"analytics-usage-cost-2026-08-24"`

  - `"experimental-claude-tag-2026-10-21"`

  - `"admin-ip-allowlist-2026-10-22"`

  - `"ce-claude-code-managed-settings-2026-10-06"`

  - `"ce-connectors-2026-09-16"`

  - `"ce-project-tags-2026-10-09"`

  - `"efs-2026-10-01"`

  - `"google-managed-data-controls-2026-09-01"`

  - `"mcp-client-2026-11-21"`

  - `"platform-efs-attestation-2026-11-05"`

  - `"resumption-2026-10-08"`

  - `"thinking-display-titles-2026-12-01"`

  - `"user-profiles-billing-2026-10-01"`

#### Returns

- `BetaConnectorRequest object`

  The requests the organization's current members made for one directory connector,
  gathered into one object. It has no ID of its own and is addressed by
  `directory_connector.id`.

  - `type: "connector_request"`

    Object type. Always `connector_request`.

    default: connector_request

  - `blocked: boolean`

    Whether a Connector Request Block is set on the connector, so that members cannot ask for it.

  - `connector_id: string or null`

    ID of the organization's Connector for this listing (prefixed `mcpsrv_`), however it was added; null while the organization has none, including after it removed one.

  - `created_at: string`

    RFC 3339 datetime string: when the earliest of its current requesters asked.

    format: date-time

  - `directory_connector: BetaDirectoryConnector`

    The directory connector the members asked for.

    - `type: "directory_connector"`

      Object type. Always `directory_connector`.

      default: directory_connector

    - `id: string`

      Tagged ID of the directory listing (`mcpd_` prefix). The same for every organization; distinct from the `mcpsrv_` ID an organization's enabled connector has.

    - `description: string or null`

      The listing's one-line description; null when the listing gives none, or once delisted.

    - `directory_url: string or null`

      The listing's page in the connector directory on claude.ai; null when the listing has no page yet, or once delisted.

    - `name: string or null`

      The listing's display name as members see it. Once the directory no longer lists the connector, this is the last name the directory gave it, or null.

    - `url: string or null`

      The origin (`scheme://host[:port]`) of the server's URL, never its path or query; null when the listing has no fixed URL (none, or one chosen at enable time), or once delisted.

  - `latest_requested_at: string`

    RFC 3339 datetime string: when a member most recently asked.

    format: date-time

  - `resolution_id: string or null`

    Identifies the decision that `status` reports (prefixed `rsln_`); every requester that decision answered carries the same value. It is null while `pending`, or when that decision was made before decisions had identifiers.

  - `resolved_at: string or null`

    RFC 3339 datetime string: when the decision that `status` reports was made; null while `pending`.

    format: date-time

  - `resolved_by: BetaConnectorRequestResolvedBy or null`

    Who made the decision that `status` reports: an `api_actor` for an Admin API key, named even after the key is deleted, or a `user_actor` for an owner in claude.ai. It is null while `pending`, when the deciding owner has left the organization or deleted their account, or when Anthropic enabled the connector.

    - `BetaConnectorUserActor object`

      A member of the organization, by identity only: their user ID, name and
      email address.

      - `type: "user_actor"`

        Actor type. Always `user_actor`.

        default: user_actor

      - `email_address: string or null`

        The member's email address; null if the account was deleted.

      - `name: string or null`

        The member's full name; null if not set or the account was deleted.

      - `user_id: string`

        Tagged ID of the user (`user_` prefix).

    - `BetaConnectorAPIActor object`

      The Admin API key that acted, identified by its ID.

      - `type: "api_actor"`

        Actor type. Always `api_actor`.

        default: api_actor

      - `api_key_id: string`

        Tagged ID of the API key (`apikey_` prefix).

  - `status: BetaConnectorRequestStatus`

    `pending` while any member is waiting for a decision; otherwise the most recent decision, `approved` or `denied`, whether made through this API or in claude.ai. It reports the requests, not whether the connector is enabled now.

    - `"approved"`

    - `"denied"`

    - `"pending"`

#### Errors

Any method can also return the general [HTTP errors](https://platform.claude.com/docs/en/api/errors?sdk=http).

Each code below is the value of `error.details.error_code` in the response body.

- `too_many_connector_requests` (HTTP status 400)

  There are more connector requests than this endpoint can read in one call, and retrying will not help. The message says which filter, if any, narrows the call.

#### Example

```bash
curl "https://api.anthropic.com/v1/organizations/connector_requests/$DIRECTORY_CONNECTOR_ID" \
    -H 'anthropic-version: 2026-10-21' \
    -H 'anthropic-beta: ce-connectors-2026-09-16' \
    -H "Authorization: Bearer $ANTHROPIC_API_KEY"
```

##### Response (200)

```json
{
  "blocked": true,
  "connector_id": "connector_id",
  "created_at": "2019-12-27T18:11:19.117Z",
  "directory_connector": {
    "id": "id",
    "description": "description",
    "directory_url": "directory_url",
    "name": "name",
    "type": "directory_connector",
    "url": "url"
  },
  "latest_requested_at": "2019-12-27T18:11:19.117Z",
  "resolution_id": "resolution_id",
  "resolved_at": "2019-12-27T18:11:19.117Z",
  "resolved_by": {
    "email_address": "email_address",
    "name": "name",
    "type": "user_actor",
    "user_id": "user_id"
  },
  "status": "approved",
  "type": "connector_request"
}
```

### Approve Connector Request

**POST** `/v1/organizations/connector_requests/{directory_connector_id}/approve`

Approve the organization's Connector Request for one directory connector: enable the
connector for the organization and approve every member waiting on it.

The connector is enabled exactly as when an owner enables it in claude.ai with no
options: under the listing's name and URL, without managed sign-in, and with no RBAC
Role assignment, so members whose role grants all connectors can use it at once. Every
waiting member is approved, with this key as `resolved_by` and one new `resolution_id`.
Any Connector Request Block on the connector is removed, and the returned Connector
Request's `connector_id` is the enabled Connector's ID. If the organization already has
a Connector for the listing, nothing is created and the members are approved against it.

The call is accepted while the Connector Request is `pending` or `approved`. While it is
`approved` and the organization still has the Connector, the call enables nothing and
only removes any block. While it is `denied`, the call returns a `400` with error code
`connector_request_denied`, because enabling a connector with nobody waiting would
leave the status `denied`. Enable the connector in claude.ai's settings instead, or
remove any Connector Request Block and approve after a member asks again.
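
These rules can be read as a decision on two fields of the Connector Request, `status` and `connector_id`. The following is a minimal sketch of that decision; the helper name `approve_effect` and its output strings are hypothetical, and it only predicts the outcome without calling the API.

```bash
# Hypothetical helper: predict what an approval does, following the rules above.
# $1 = the request's status; $2 = its connector_id, or "null" when there is none.
approve_effect() {
  case "$1" in
    pending)
      if [ "$2" = "null" ]; then
        # Enabling can still fail with one of the documented 400 error codes.
        echo "enable connector, approve members, remove any block"
      else
        echo "approve members against the existing connector, remove any block"
      fi
      ;;
    approved)
      if [ "$2" = "null" ]; then
        # A connector enabled earlier and since removed cannot be enabled through this API.
        echo "400 connector_previously_removed"
      else
        echo "remove any block only"
      fi
      ;;
    denied)
      echo "400 connector_request_denied"
      ;;
    *)
      echo "unknown status: $1" >&2
      return 2
      ;;
  esac
}
```

A script could run this on a freshly retrieved Connector Request to skip a call that would return `connector_request_denied`.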

Some connectors cannot be enabled through this API while the organization has no
Connector for the listing. In these cases the call returns a `400`:

- `connector_requires_setup`: the connector needs input at enable time that only
  claude.ai's settings can take; `details.setup` says which input.

- `connector_previously_removed`: the organization enabled the connector earlier and has
  since removed it.

- `legal_attestation_required`: the organization must accept legal terms each time it
  enables a connector; this applies to any connector.

- `connector_unavailable`: the connector cannot be enabled in claude.ai either.

In the first three cases an owner can enable the connector in claude.ai, which approves
this request. In the last case, deny the request so that the members waiting on it are
answered.

Approvals that enable a connector are also rate limited per organization, in addition to
the Admin API's request limits. A `429` means nothing changed.

Approval runs in steps that each take effect independently. A `503` means the call
may have stopped partway: a Connector it enabled stays enabled, members it approved
stay approved, and repeating the call completes the rest. A `503` with error code
`block_not_removed` means that every step except removing the block succeeded. Repeat the
call, or delete the Connector Request Block, to finish.
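
Because repeating the call finishes a partial approval, a caller can retry on `503`. The following is a minimal sketch of such a loop; the function name `approve_with_retry`, the default cap of five attempts, and the linear backoff are assumptions for illustration, not values the API prescribes.

```bash
# Hypothetical helper: POST the approval and repeat it while the API returns 503.
# $1 = directory connector ID (mcpd_ prefix); $2 = optional maximum attempts.
approve_with_retry() {
  id="$1"
  max_attempts="${2:-5}" # assumption: an arbitrary cap
  attempt=1
  while :; do
    # -o /dev/null discards the body; -w prints only the HTTP status code.
    code=$(curl -sS -o /dev/null -w '%{http_code}' -X POST \
      -H 'Content-Length: 0' \
      -H 'anthropic-version: 2026-10-21' \
      -H 'anthropic-beta: ce-connectors-2026-09-16' \
      -H "Authorization: Bearer $ANTHROPIC_API_KEY" \
      "https://api.anthropic.com/v1/organizations/connector_requests/$id/approve")
    # Stop on any status other than 503, or once the attempts run out.
    if [ "$code" != "503" ] || [ "$attempt" -ge "$max_attempts" ]; then
      break
    fi
    sleep $((attempt * 2)) # assumption: linear backoff in seconds
    attempt=$((attempt + 1))
  done
  echo "$code"
  [ "$code" = "200" ] # succeed only when the final response was a 200
}
```

The loop retries only `503` and reports every other status, including `400` and `429`, to the caller.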

**Accepted credentials:** an Admin API key with the `write:connector_requests` scope.

Every request must include the beta header `anthropic-beta: ce-connectors-2026-09-16`. A request without it returns `404`, exactly as if the endpoint did not exist. The Connectors API is in beta and is available to Claude Enterprise organizations only. It is not available to Claude Platform (Claude Console) organizations, or to organizations with HIPAA readiness enabled.

#### Path parameters

- `directory_connector_id: string`

  ID of the connector's listing in the connector directory (prefixed `mcpd_`), the same ID as `directory_connector.id` on Connector Requests and Connector Request Blocks.

#### Headers

- `"anthropic-beta": array of AnthropicBeta`

  This endpoint is in beta: requests must send `ce-connectors-2026-09-16` in this header.

  - `string`

  - `"computer-use-2024-10-22"`

  - `"computer-use-2025-01-24"`

  - `"output-128k-2025-02-19"`

  - `"mcp-client-2025-04-04"`

  - `"mcp-client-2025-11-20"`

  - `"dev-full-thinking-2025-05-14"`

  - `"interleaved-thinking-2025-05-14"`

  - `"code-execution-2025-05-22"`

  - `"context-1m-2025-08-07"`

  - `"context-management-2025-06-27"`

  - `"model-context-window-exceeded-2025-08-26"`

  - `"fast-mode-2026-02-01"`

  - `"output-300k-2026-03-24"`

  - `"user-profiles-2026-03-24"`

  - `"user-profiles-2026-08-18"`

  - `"user-profiles-2026-09-04"`

  - `"advisor-tool-2026-03-01"`

  - `"managed-agents-2026-04-01"`

  - `"dreaming-2026-04-21"`

  - `"thinking-token-count-2026-05-13"`

  - `"server-side-fallback-2026-06-01"`

  - `"server-side-fallback-2026-07-01"`

  - `"fallback-credit-2026-06-01"`

  - `"fallback-credit-2026-07-01"`

  - `"agent-memory-2026-07-22"`

  - `"mid-conversation-tool-changes-2026-07-01"`

  - `"compact-2026-01-12"`

  - `"computer-use-2025-11-24"`

  - `"mcp-tunnels-2026-06-22"`

  - `"structured-outputs-2025-11-13"`

  - `"task-budgets-2026-03-13"`

  - `"thinking-display-updates-2026-08-18"`

  - `"mid-conversation-output-config-2026-07-01"`

  - `"thinking-binding-controls-2026-08-01"`

  - `"mid-conversation-system-clear-at-2026-08-21"`

  - `"compact-2026-09-04"`

  - `"inline-tools-2026-09-15"`

  - `"mcp-client-2026-09-15"`

  - `"ce-plugins-2026-09-01"`

  - `"spend-limit-reads-2026-09-26"`

  - `"telemetry-destinations-2026-08-11"`

  - `"webhooks-2026-10-07"`

  - `"admin-user-sign-out-2026-10-08"`

  - `"message-threads-2026-08-12"`

  - `"analytics-usage-cost-2026-08-24"`

  - `"experimental-claude-tag-2026-10-21"`

  - `"admin-ip-allowlist-2026-10-22"`

  - `"ce-claude-code-managed-settings-2026-10-06"`

  - `"ce-connectors-2026-09-16"`

  - `"ce-project-tags-2026-10-09"`

  - `"efs-2026-10-01"`

  - `"google-managed-data-controls-2026-09-01"`

  - `"mcp-client-2026-11-21"`

  - `"platform-efs-attestation-2026-11-05"`

  - `"resumption-2026-10-08"`

  - `"thinking-display-titles-2026-12-01"`

  - `"user-profiles-billing-2026-10-01"`

#### Returns

- `BetaConnectorRequest object`

  The requests the organization's current members made for one directory connector,
  gathered into one object. It has no ID of its own and is addressed by
  `directory_connector.id`.

  - `type: "connector_request"`

    Object type. Always `connector_request`.

    default: connector_request

  - `blocked: boolean`

    Whether a Connector Request Block is set on the connector, so that members cannot ask for it.

  - `connector_id: string or null`

    ID of the organization's Connector for this listing (prefixed `mcpsrv_`), however it was added. It is null while the organization has none, including after it removed one.

  - `created_at: string`

    RFC 3339 datetime string: when the earliest of its current requesters asked.

    format: date-time

  - `directory_connector: BetaDirectoryConnector`

    The directory connector the members asked for.

    - `type: "directory_connector"`

      Object type. Always `directory_connector`.

      default: directory_connector

    - `id: string`

      Tagged ID of the directory listing (`mcpd_` prefix). The same for every organization; distinct from the `mcpsrv_` ID an organization's enabled connector has.

    - `description: string or null`

      The listing's one-line description; null when the listing gives none, or once delisted.

    - `directory_url: string or null`

      The listing's page in the connector directory on claude.ai; null when the listing has no page yet, or once delisted.

    - `name: string or null`

      The listing's display name as members see it; when the directory no longer lists the connector, the last name the directory gave it, or null.

    - `url: string or null`

      The origin (`scheme://host[:port]`) of the server's URL, never its path or query; null when the listing has no fixed URL (none, or one chosen at enable time), or once delisted.

  - `latest_requested_at: string`

    RFC 3339 datetime string: when a member most recently asked.

    format: date-time

  - `resolution_id: string or null`

    Identifies the decision that `status` reports (prefixed `rsln_`); the same on every requester that decision answered. It is null while `pending`, or when that decision was made before decisions had identifiers.

  - `resolved_at: string or null`

    RFC 3339 datetime string: when the decision that `status` reports was made; null while `pending`.

    format: date-time

  - `resolved_by: BetaConnectorRequestResolvedBy or null`

    Who made the decision that `status` reports: an `api_actor` for an Admin API key, named even after the key is deleted, or a `user_actor` for an owner in claude.ai. It is null while `pending`, when the deciding owner has left the organization or deleted their account, or when Anthropic enabled the connector.

    - `BetaConnectorUserActor object`

      A member of the organization, by identity only: their user ID, name and
      email address.

      - `type: "user_actor"`

        Actor type. Always `user_actor`.

        default: user_actor

      - `email_address: string or null`

        The member's email address; null if the account was deleted.

      - `name: string or null`

        The member's full name; null if not set or the account was deleted.

      - `user_id: string`

        Tagged ID of the user (`user_` prefix).

    - `BetaConnectorAPIActor object`

      The Admin API key that acted, identified by its ID.

      - `type: "api_actor"`

        Actor type. Always `api_actor`.

        default: api_actor

      - `api_key_id: string`

        Tagged ID of the API key (`apikey_` prefix).

  - `status: BetaConnectorRequestStatus`

    `pending` while any member is waiting for a decision; otherwise the most recent decision, `approved` or `denied`, whether made through this API or in claude.ai. It reports the requests, not whether the connector is enabled now.

    - `"approved"`

    - `"denied"`

    - `"pending"`

#### Errors

Any method can also return the general [HTTP errors](https://platform.claude.com/docs/en/api/errors?sdk=http).

Each code below is the value of `error.details.error_code` in the response body.

- `cmek_key_disabled` (HTTP status 400)

  The workspace's customer-managed encryption key is disabled or revoked. Re-enable the key, then retry.

- `connector_previously_removed` (HTTP status 400)

  The organization enabled this connector earlier and has since removed it. Only an owner in claude.ai can enable it again, and doing so approves the Connector Request.

- `connector_request_denied` (HTTP status 400)

  The Connector Request was denied and no member is waiting on it, so it cannot be approved. Enable the connector in claude.ai's settings, or remove any Connector Request Block and approve after a member asks again.

- `connector_requires_setup` (HTTP status 400)

  Enabling the connector needs input that only claude.ai's settings can take, so it cannot be enabled through this API. An owner who enables it in claude.ai approves the Connector Request.

- `connector_unavailable` (HTTP status 400)

  The connector cannot be enabled for the organization, through this API or in claude.ai: for example, the connector directory no longer lists it or does not offer it to the organization. Deny the Connector Request so that the members waiting on it are answered.

- `legal_attestation_required` (HTTP status 400)

  The organization must accept legal terms each time it enables a connector, which only a signed-in owner can do, so the connector cannot be enabled through this API. An owner who enables it in claude.ai approves the Connector Request.

- `too_many_connector_requests` (HTTP status 400)

  There are more connector requests than this endpoint can read in one call, and retrying will not help. The message says which filter, if any, narrows the call.

- `sandbox_egress_restricted` (HTTP status 403)

  The request came from a Claude sandbox with restricted network access, which is not allowed to make this request. Send it from outside the sandbox, or from a sandbox with unrestricted network access.

- `block_not_removed` (HTTP status 503)

  The connector was enabled and the Connector Request approved, but its Connector Request Block could not be removed. Repeat the request, or delete the block, to finish.
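
The error codes above each point to a next step, so a script can branch on `error.details.error_code`. The following is a minimal sketch; the function name `approve_next_step` and its output strings are hypothetical, and the `sed` match is a simplification that stands in for a real JSON parser.

```bash
# Hypothetical helper: read an error response body on stdin and suggest a next step.
approve_next_step() {
  # Simplification: a text match for the first "error_code" string value.
  error_code=$(sed -n 's/.*"error_code" *: *"\([^"]*\)".*/\1/p' | head -n 1)
  case "$error_code" in
    block_not_removed)
      echo "repeat the request, or delete the block" ;;
    cmek_key_disabled)
      echo "re-enable the encryption key, then retry" ;;
    connector_previously_removed | connector_requires_setup | legal_attestation_required)
      echo "ask an owner to enable the connector in claude.ai" ;;
    connector_request_denied)
      echo "enable in claude.ai, or unblock and approve after a member asks again" ;;
    connector_unavailable)
      echo "deny the request" ;;
    sandbox_egress_restricted)
      echo "resend from outside the restricted sandbox" ;;
    too_many_connector_requests)
      echo "do not retry; read the error message" ;;
    *)
      # No endpoint-specific code was found in the body.
      echo "handle as a general HTTP error" ;;
  esac
}
```

Pipe the body of a failed approval into the function, for example `approve_next_step < response.json` (the file name is hypothetical).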

#### Example

```bash
curl https://api.anthropic.com/v1/organizations/connector_requests/$DIRECTORY_CONNECTOR_ID/approve \
    -X POST \
    -H 'Content-Length: 0' \
    -H 'anthropic-version: 2026-10-21' \
    -H 'anthropic-beta: ce-connectors-2026-09-16' \
    -H "Authorization: Bearer $ANTHROPIC_API_KEY"
```

##### Response (200)

```json
{
  "blocked": true,
  "connector_id": "connector_id",
  "created_at": "2019-12-27T18:11:19.117Z",
  "directory_connector": {
    "id": "id",
    "description": "description",
    "directory_url": "directory_url",
    "name": "name",
    "type": "directory_connector",
    "url": "url"
  },
  "latest_requested_at": "2019-12-27T18:11:19.117Z",
  "resolution_id": "resolution_id",
  "resolved_at": "2019-12-27T18:11:19.117Z",
  "resolved_by": {
    "email_address": "email_address",
    "name": "name",
    "type": "user_actor",
    "user_id": "user_id"
  },
  "status": "approved",
  "type": "connector_request"
}
```

### Deny Connector Request

**POST** `/v1/organizations/connector_requests/{directory_connector_id}/deny`

Deny the organization's Connector Request for one directory connector: deny every member
waiting on it and, when `block` is `true`, also block the connector so that members can
no longer ask for it.

The denial uses this key as `resolved_by` and one new `resolution_id`. Members are not
emailed; claude.ai shows them the outcome. While the Connector Request is `denied`, the
call is accepted as a retry, and it sets the block if `block` is `true` and no block is
set yet. While the Connector Request is `approved`, the call returns a `400`
with error code `connector_request_approved`. Set a Connector Request Block instead if
members should not be able to ask for the connector again.
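
The outcome of a denial depends on the request's `status`, the `block` parameter, and whether the connector is already `blocked`. The following is a minimal sketch of those rules; the helper name `deny_effect` and its output strings are hypothetical, and it makes no API call.

```bash
# Hypothetical helper: predict what a denial does, following the rules above.
# $1 = status; $2 = the block parameter; $3 = the request's current blocked value.
deny_effect() {
  case "$1" in
    pending)
      if [ "$2" = "true" ]; then
        echo "deny waiting members and block the connector"
      else
        echo "deny waiting members"
      fi
      ;;
    denied)
      # Accepted as a retry; the block is set only if requested and not yet set.
      if [ "$2" = "true" ] && [ "$3" = "false" ]; then
        echo "retry: set the block"
      else
        echo "retry: block unchanged"
      fi
      ;;
    approved)
      echo "400 connector_request_approved"
      ;;
    *)
      echo "unknown status: $1" >&2
      return 2
      ;;
  esac
}
```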

Denial runs in steps that each take effect independently. A `503` means the call may
have stopped partway: members it denied stay denied, and repeating the call completes
the rest. A `503` with error code `block_not_recorded` means that the members were
denied but the block was not recorded. Repeat the call to finish.

**Accepted credentials:** an Admin API key with the `write:connector_requests` scope.

Every request must include the beta header `anthropic-beta: ce-connectors-2026-09-16`. A request without it returns `404`, exactly as if the endpoint did not exist. The Connectors API is in beta and is available to Claude Enterprise organizations only. It is not available to Claude Platform (Claude Console) organizations, or to organizations with HIPAA readiness enabled.

#### Path parameters

- `directory_connector_id: string`

  ID of the connector's listing in the connector directory (prefixed `mcpd_`), the same ID as `directory_connector.id` on Connector Requests and Connector Request Blocks.

#### Headers

- `"anthropic-beta": array of AnthropicBeta`

  This endpoint is in beta: requests must send `ce-connectors-2026-09-16` in this header.

  - `string`

  - `"computer-use-2024-10-22"`

  - `"computer-use-2025-01-24"`

  - `"output-128k-2025-02-19"`

  - `"mcp-client-2025-04-04"`

  - `"mcp-client-2025-11-20"`

  - `"dev-full-thinking-2025-05-14"`

  - `"interleaved-thinking-2025-05-14"`

  - `"code-execution-2025-05-22"`

  - `"context-1m-2025-08-07"`

  - `"context-management-2025-06-27"`

  - `"model-context-window-exceeded-2025-08-26"`

  - `"fast-mode-2026-02-01"`

  - `"output-300k-2026-03-24"`

  - `"user-profiles-2026-03-24"`

  - `"user-profiles-2026-08-18"`

  - `"user-profiles-2026-09-04"`

  - `"advisor-tool-2026-03-01"`

  - `"managed-agents-2026-04-01"`

  - `"dreaming-2026-04-21"`

  - `"thinking-token-count-2026-05-13"`

  - `"server-side-fallback-2026-06-01"`

  - `"server-side-fallback-2026-07-01"`

  - `"fallback-credit-2026-06-01"`

  - `"fallback-credit-2026-07-01"`

  - `"agent-memory-2026-07-22"`

  - `"mid-conversation-tool-changes-2026-07-01"`

  - `"compact-2026-01-12"`

  - `"computer-use-2025-11-24"`

  - `"mcp-tunnels-2026-06-22"`

  - `"structured-outputs-2025-11-13"`

  - `"task-budgets-2026-03-13"`

  - `"thinking-display-updates-2026-08-18"`

  - `"mid-conversation-output-config-2026-07-01"`

  - `"thinking-binding-controls-2026-08-01"`

  - `"mid-conversation-system-clear-at-2026-08-21"`

  - `"compact-2026-09-04"`

  - `"inline-tools-2026-09-15"`

  - `"mcp-client-2026-09-15"`

  - `"ce-plugins-2026-09-01"`

  - `"spend-limit-reads-2026-09-26"`

  - `"telemetry-destinations-2026-08-11"`

  - `"webhooks-2026-10-07"`

  - `"admin-user-sign-out-2026-10-08"`

  - `"message-threads-2026-08-12"`

  - `"analytics-usage-cost-2026-08-24"`

  - `"experimental-claude-tag-2026-10-21"`

  - `"admin-ip-allowlist-2026-10-22"`

  - `"ce-claude-code-managed-settings-2026-10-06"`

  - `"ce-connectors-2026-09-16"`

  - `"ce-project-tags-2026-10-09"`

  - `"efs-2026-10-01"`

  - `"google-managed-data-controls-2026-09-01"`

  - `"mcp-client-2026-11-21"`

  - `"platform-efs-attestation-2026-11-05"`

  - `"resumption-2026-10-08"`

  - `"thinking-display-titles-2026-12-01"`

  - `"user-profiles-billing-2026-10-01"`

#### Body parameters

- `block: optional boolean`

  Also set a Connector Request Block on the connector, so that members can no longer ask for it. Defaults to `false`.
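
To deny a request and block the connector in one call, send `block` in the body. The following is a minimal sketch, assuming the body is JSON sent with `Content-Type: application/json`; the wrapper name `deny_and_block` is hypothetical.

```bash
# Hypothetical wrapper: deny the request and set a Connector Request Block.
# $1 = directory connector ID (mcpd_ prefix).
deny_and_block() {
  # Assumption: the body is JSON; block defaults to false when omitted.
  curl -sS -X POST \
    "https://api.anthropic.com/v1/organizations/connector_requests/$1/deny" \
    -H 'Content-Type: application/json' \
    -H 'anthropic-version: 2026-10-21' \
    -H 'anthropic-beta: ce-connectors-2026-09-16' \
    -H "Authorization: Bearer $ANTHROPIC_API_KEY" \
    -d '{"block": true}'
}
```

Call it as `deny_and_block "$DIRECTORY_CONNECTOR_ID"`.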

#### Returns

- `BetaConnectorRequest object`

  The requests the organization's current members made for one directory connector,
  gathered into one object. It has no ID of its own and is addressed by
  `directory_connector.id`.

  - `type: "connector_request"`

    Object type. Always `connector_request`.

    default: connector_request

  - `blocked: boolean`

    Whether a Connector Request Block is set on the connector, so that members cannot ask for it.

  - `connector_id: string or null`

    ID of the organization's Connector for this listing (prefixed `mcpsrv_`), however it was added. It is null while the organization has none, including after it removed one.

  - `created_at: string`

    RFC 3339 datetime string: when the earliest of its current requesters asked.

    format: date-time

  - `directory_connector: BetaDirectoryConnector`

    The directory connector the members asked for.

    - `type: "directory_connector"`

      Object type. Always `directory_connector`.

      default: directory_connector

    - `id: string`

      Tagged ID of the directory listing (`mcpd_` prefix). The same for every organization; distinct from the `mcpsrv_` ID an organization's enabled connector has.

    - `description: string or null`

      The listing's one-line description; null when the listing gives none, or once delisted.

    - `directory_url: string or null`

      The listing's page in the connector directory on claude.ai; null when the listing has no page yet, or once delisted.

    - `name: string or null`

      The listing's display name as members see it; when the directory no longer lists the connector, the last name the directory gave it, or null.

    - `url: string or null`

      The origin (`scheme://host[:port]`) of the server's URL, never its path or query; null when the listing has no fixed URL (none, or one chosen at enable time), or once delisted.

  - `latest_requested_at: string`

    RFC 3339 datetime string: when a member most recently asked.

    format: date-time

  - `resolution_id: string or null`

    Identifies the decision that `status` reports (prefixed `rsln_`); the same on every requester that decision answered. It is null while `pending`, or when that decision was made before decisions had identifiers.

  - `resolved_at: string or null`

    RFC 3339 datetime string: when the decision that `status` reports was made; null while `pending`.

    format: date-time

  - `resolved_by: BetaConnectorRequestResolvedBy or null`

    Who made the decision that `status` reports: an `api_actor` for an Admin API key, named even after the key is deleted, or a `user_actor` for an owner in claude.ai. It is null while `pending`, when the deciding owner has left the organization or deleted their account, or when Anthropic enabled the connector.

    - `BetaConnectorUserActor object`

      A member of the organization, by identity only: their user ID, name and
      email address.

      - `type: "user_actor"`

        Actor type. Always `user_actor`.

        default: user_actor

      - `email_address: string or null`

        The member's email address; null if the account was deleted.

      - `name: string or null`

        The member's full name; null if not set or the account was deleted.

      - `user_id: string`

        Tagged ID of the user (`user_` prefix).

    - `BetaConnectorAPIActor object`

      The Admin API key that acted, identified by its ID.

      - `type: "api_actor"`

        Actor type. Always `api_actor`.

        default: api_actor

      - `api_key_id: string`

        Tagged ID of the API key (`apikey_` prefix).

  - `status: BetaConnectorRequestStatus`

    `pending` while any member is waiting for a decision; otherwise the most recent decision, `approved` or `denied`, whether made through this API or in claude.ai. It reports the requests, not whether the connector is enabled now.

    - `"approved"`

    - `"denied"`

    - `"pending"`

#### Errors

Any method can also return the general [HTTP errors](https://platform.claude.com/docs/en/api/errors?sdk=http).

Each code below is the value of `error.details.error_code` in the response body.

- `connector_request_approved` (HTTP status 400)

  The Connector Request is already approved and no member is waiting on it, so it cannot be denied. Set a Connector Request Block if members should not be able to ask for the connector again.

- `too_many_connector_requests` (HTTP status 400)

  There are more connector requests than this endpoint can read in one call, and retrying will not help. The message says which filter, if any, narrows the call.

- `sandbox_egress_restricted` (HTTP status 403)

  The request came from a Claude sandbox with restricted network access, which is not allowed to make this request. Send it from outside the sandbox, or from a sandbox with unrestricted network access.

- `block_not_recorded` (HTTP status 503)

  The members waiting on the connector were denied, but the Connector Request Block could not be recorded. Repeat the request to finish.

#### Example

```bash
curl https://api.anthropic.com/v1/organizations/connector_requests/$DIRECTORY_CONNECTOR_ID/deny \
    -X POST \
    -H 'anthropic-version: 2026-10-21' \
    -H 'anthropic-beta: ce-connectors-2026-09-16' \
    -H "Authorization: Bearer $ANTHROPIC_API_KEY"
```

##### Response (200)

```json
{
  "blocked": true,
  "connector_id": "connector_id",
  "created_at": "2019-12-27T18:11:19.117Z",
  "directory_connector": {
    "id": "id",
    "description": "description",
    "directory_url": "directory_url",
    "name": "name",
    "type": "directory_connector",
    "url": "url"
  },
  "latest_requested_at": "2019-12-27T18:11:19.117Z",
  "resolution_id": "resolution_id",
  "resolved_at": "2019-12-27T18:11:19.117Z",
  "resolved_by": {
    "email_address": "email_address",
    "name": "name",
    "type": "user_actor",
    "user_id": "user_id"
  },
  "status": "approved",
  "type": "connector_request"
}
```

## Organization › Connector Requests › Requesters

### List Connector Request Requesters

**GET** `/v1/organizations/connector_requests/{directory_connector_id}/requesters`

List the members who asked for one directory connector, one entry per request, newest
first.

A member who asked again after a decision has one entry per request, and only current
members' requests are listed. The entries that one decision answered share its
`resolution_id`, so filter by `resolution_ids[]` to list the members one decision
answered. Returns `404` when no current member of the organization has asked for the
connector.
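
For example, the `resolution_id` returned by an approval or denial can be passed back as a filter to see whom that decision answered. The following is a minimal sketch; the wrapper name `requesters_for_resolution` is hypothetical.

```bash
# Hypothetical wrapper: list the requests that one decision answered.
# $1 = directory connector ID (mcpd_ prefix); $2 = resolution ID (rsln_ prefix).
requesters_for_resolution() {
  # -G moves the --data-urlencode value into the query string of a GET request.
  curl -sS -G \
    "https://api.anthropic.com/v1/organizations/connector_requests/$1/requesters" \
    --data-urlencode "resolution_ids[]=$2" \
    -H 'anthropic-version: 2026-10-21' \
    -H 'anthropic-beta: ce-connectors-2026-09-16' \
    -H "Authorization: Bearer $ANTHROPIC_API_KEY"
}
```

This returns only the first page of results.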

**Accepted credentials:** an Admin API key with the `read:connectors` or `read:org_audit` scope, or a Compliance Access Key with the `read:compliance_org_data` scope. The `read:compliance_org_data` scope is accepted only while the Compliance API is enabled.

Every request must include the beta header `anthropic-beta: ce-connectors-2026-09-16`. A request without it returns `404`, exactly as if the endpoint did not exist. The Connectors API is in beta and is available to Claude Enterprise organizations only. It is not available to Claude Platform (Claude Console) organizations, or to organizations with HIPAA readiness enabled.

#### Path parameters

- `directory_connector_id: string`

  ID of the connector's listing in the connector directory (prefixed `mcpd_`), the same ID as `directory_connector.id` on Connector Requests and Connector Request Blocks.

#### Query parameters

- `"actor_ids[]": optional array of string`

  Only these members' requests (user IDs, prefixed `user_`); at most 100.

- `limit: optional number`

  Page size; default 20, max 100.

  default: 20, minimum: 1, maximum: 100

- `organization_id: optional string`

  For a `read:compliance_org_data` or `read:org_audit` key created for all of a parent organization's linked organizations, this names a child organization of that parent to read instead of the organization the key was created in. Give it as the organization's UUID or its `org_`-prefixed ID. A value that is neither returns a `400`; an organization that is not a child of the key's parent, or where the Connectors API is not available, returns a `404`. Any other key may pass only its own organization's ID here; another organization returns a `404`. A key with no organization of its own must always pass `organization_id`.

- `page: optional string`

  Opaque cursor from a previous response's `next_page`.

- `"resolution_ids[]": optional array of string`

  Only the requests these decisions answered (`resolution_id` values, prefixed `rsln_`); at most 100.

- `"status[]": optional array of BetaConnectorRequestStatus`

  Only requests with these statuses. Omit for all.

  - `"approved"`

  - `"denied"`

  - `"pending"`
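
The query parameters above can be combined, for example to read a child organization's requests with selected statuses. The following is a minimal sketch, assuming an array parameter is sent by repeating its key once per value; the function name `list_requesters_by_status` is hypothetical.

```bash
# Hypothetical wrapper: list one organization's requests with the given statuses.
# $1 = directory connector ID; $2 = organization ID; remaining args = statuses.
list_requesters_by_status() {
  id="$1"
  org="$2"
  shift 2
  count=$#
  # Append one curl option pair per status (assumption: repeated status[] keys).
  for s in "$@"; do
    case "$s" in
      approved | denied | pending) set -- "$@" --data-urlencode "status[]=$s" ;;
      *) echo "invalid status: $s" >&2; return 2 ;;
    esac
  done
  shift "$count" # drop the raw status words, keeping only the curl options
  curl -sS -G \
    "https://api.anthropic.com/v1/organizations/connector_requests/$id/requesters" \
    --data-urlencode "organization_id=$org" \
    "$@" \
    -H 'anthropic-version: 2026-10-21' \
    -H 'anthropic-beta: ce-connectors-2026-09-16' \
    -H "Authorization: Bearer $ANTHROPIC_API_KEY"
}
```

Passing no statuses sends no `status[]` parameter, which lists requests of every status.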

#### Headers

- `"anthropic-beta": array of AnthropicBeta`

  This endpoint is in beta: requests must send `ce-connectors-2026-09-16` in this header.

  - `string`

  - `"computer-use-2024-10-22"`

  - `"computer-use-2025-01-24"`

  - `"output-128k-2025-02-19"`

  - `"mcp-client-2025-04-04"`

  - `"mcp-client-2025-11-20"`

  - `"dev-full-thinking-2025-05-14"`

  - `"interleaved-thinking-2025-05-14"`

  - `"code-execution-2025-05-22"`

  - `"context-1m-2025-08-07"`

  - `"context-management-2025-06-27"`

  - `"model-context-window-exceeded-2025-08-26"`

  - `"fast-mode-2026-02-01"`

  - `"output-300k-2026-03-24"`

  - `"user-profiles-2026-03-24"`

  - `"user-profiles-2026-08-18"`

  - `"user-profiles-2026-09-04"`

  - `"advisor-tool-2026-03-01"`

  - `"managed-agents-2026-04-01"`

  - `"dreaming-2026-04-21"`

  - `"thinking-token-count-2026-05-13"`

  - `"server-side-fallback-2026-06-01"`

  - `"server-side-fallback-2026-07-01"`

  - `"fallback-credit-2026-06-01"`

  - `"fallback-credit-2026-07-01"`

  - `"agent-memory-2026-07-22"`

  - `"mid-conversation-tool-changes-2026-07-01"`

  - `"compact-2026-01-12"`

  - `"computer-use-2025-11-24"`

  - `"mcp-tunnels-2026-06-22"`

  - `"structured-outputs-2025-11-13"`

  - `"task-budgets-2026-03-13"`

  - `"thinking-display-updates-2026-08-18"`

  - `"mid-conversation-output-config-2026-07-01"`

  - `"thinking-binding-controls-2026-08-01"`

  - `"mid-conversation-system-clear-at-2026-08-21"`

  - `"compact-2026-09-04"`

  - `"inline-tools-2026-09-15"`

  - `"mcp-client-2026-09-15"`

  - `"ce-plugins-2026-09-01"`

  - `"spend-limit-reads-2026-09-26"`

  - `"telemetry-destinations-2026-08-11"`

  - `"webhooks-2026-10-07"`

  - `"admin-user-sign-out-2026-10-08"`

  - `"message-threads-2026-08-12"`

  - `"analytics-usage-cost-2026-08-24"`

  - `"experimental-claude-tag-2026-10-21"`

  - `"admin-ip-allowlist-2026-10-22"`

  - `"ce-claude-code-managed-settings-2026-10-06"`

  - `"ce-connectors-2026-09-16"`

  - `"ce-project-tags-2026-10-09"`

  - `"efs-2026-10-01"`

  - `"google-managed-data-controls-2026-09-01"`

  - `"mcp-client-2026-11-21"`

  - `"platform-efs-attestation-2026-11-05"`

  - `"resumption-2026-10-08"`

  - `"thinking-display-titles-2026-12-01"`

  - `"user-profiles-billing-2026-10-01"`

#### Returns

- `data: array of BetaConnectorRequestRequester`

  - `type: "connector_request_requester"`

    Object type. Always `connector_request_requester`.

    default: connector_request_requester

  - `actor: BetaConnectorUserActor or BetaConnectorAPIActor`

    The member who asked, as a `user_actor`.

    - `BetaConnectorUserActor object`

      A member of the organization, by identity only: their user ID, name and
      email address.

      - `type: "user_actor"`

        Actor type. Always `user_actor`.

        default: user_actor

      - `email_address: string or null`

        The member's email address; null if the account was deleted.

      - `name: string or null`

        The member's full name; null if not set or the account was deleted.

      - `user_id: string`

        Tagged ID of the user (`user_` prefix).

    - `BetaConnectorAPIActor object`

      The Admin API key that acted, identified by its ID.

      - `type: "api_actor"`

        Actor type. Always `api_actor`.

        default: api_actor

      - `api_key_id: string`

        Tagged ID of the API key (`apikey_` prefix).

  - `created_at: string`

    RFC 3339 datetime string: when the member asked.

    format: date-time

  - `directory_connector_id: string`

    The Connector Request this entry belongs to: the directory connector's ID (prefixed `mcpd_`).

  - `resolution_id: string or null`

    Identifies the decision that answered this request (prefixed `rsln_`), as on a Connector Request's `resolution_id`, and null in the same cases.

  - `resolved_at: string or null`

    RFC 3339 datetime string: when this request was decided; null while `pending`.

    format: date-time

  - `resolved_by: BetaConnectorRequestResolvedBy or null`

    Who decided this request, as on a Connector Request's `resolved_by`, and null in the same cases.

    - `BetaConnectorUserActor object`

      A member of the organization, by identity only: their user ID, name and
      email address.

    - `BetaConnectorAPIActor object`

      The Admin API key that acted, identified by its ID.

  - `status: BetaConnectorRequestStatus`

    `pending` until this request is decided, then `approved` or `denied`.

    - `"approved"`

    - `"denied"`

    - `"pending"`

- `next_page: string or null`

  Token to provide as `page` in the subsequent request to retrieve the next page of data.
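
To read every requester, pass each response's `next_page` back as `page`. The following is a minimal sketch, assuming `next_page` is null on the last page; the function name `list_all_requesters` is hypothetical, and the `sed` match is a simplification that stands in for a real JSON parser.

```bash
# Hypothetical helper: print every page of requesters for one directory connector.
# $1 = directory connector ID (mcpd_ prefix).
list_all_requesters() {
  id="$1"
  page=""
  while :; do
    # The page parameter is added only once a cursor is known; -f fails on HTTP errors.
    body=$(curl -sSf -G \
      "https://api.anthropic.com/v1/organizations/connector_requests/$id/requesters" \
      --data-urlencode 'limit=100' \
      ${page:+--data-urlencode "page=$page"} \
      -H 'anthropic-version: 2026-10-21' \
      -H 'anthropic-beta: ce-connectors-2026-09-16' \
      -H "Authorization: Bearer $ANTHROPIC_API_KEY") || return 1
    printf '%s\n' "$body"
    # Simplification: match a string next_page; null does not match and yields "".
    page=$(printf '%s\n' "$body" | sed -n 's/.*"next_page" *: *"\([^"]*\)".*/\1/p')
    # Assumption: a null next_page marks the last page.
    [ -n "$page" ] || break
  done
}
```

The cursor is opaque, so the loop passes it through unchanged apart from URL encoding.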

#### Errors

Any method can also return the general [HTTP errors](https://platform.claude.com/docs/en/api/errors?sdk=http).

Each code below is the value of `error.details.error_code` in the response body.

- `too_many_connector_requests` (HTTP status 400)

  There are more connector requests than this endpoint can read in one call, and retrying will not help. The message says which filter, if any, narrows the call.

#### Example

```bash
curl https://api.anthropic.com/v1/organizations/connector_requests/$DIRECTORY_CONNECTOR_ID/requesters \
    -H 'anthropic-version: 2026-10-21' \
    -H 'anthropic-beta: ce-connectors-2026-09-16' \
    -H "Authorization: Bearer $ANTHROPIC_API_KEY"
```

##### Response (200)

```json
{
  "data": [
    {
      "actor": {
        "email_address": "email_address",
        "name": "name",
        "type": "user_actor",
        "user_id": "user_id"
      },
      "created_at": "2019-12-27T18:11:19.117Z",
      "directory_connector_id": "directory_connector_id",
      "resolution_id": "resolution_id",
      "resolved_at": "2019-12-27T18:11:19.117Z",
      "resolved_by": {
        "email_address": "email_address",
        "name": "name",
        "type": "user_actor",
        "user_id": "user_id"
      },
      "status": "approved",
      "type": "connector_request_requester"
    }
  ],
  "next_page": "next_page"
}
```

## Organization › Connector Request Blocks

### List Connector Request Blocks

**GET** `/v1/organizations/connector_request_blocks`

List the organization's Connector Request Blocks, the most recently set first.

A Connector Request Block stops the organization's members from asking for one directory
connector in claude.ai. It is identified by `directory_connector.id` and has no ID of
its own.

A block is set with the Set Connector Request Block endpoint, by denying a Connector
Request with `block`, or by an owner who declines the connector with a block in
claude.ai. It does not expire.

A block is removed with the Delete Connector Request Block endpoint, by approving the
connector's Connector Request, or when an owner enables the connector in claude.ai.

A block can exist for a connector that nobody asked for,
and is independent of a Connector Request's `status`.
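
The ways a block is set and removed amount to a two-state lifecycle. The following is a minimal sketch of it; the function name `next_block_state` and all event names are hypothetical labels, not API values, and it assumes that any event not listed above leaves the block as it was.

```bash
# Hypothetical model of a block's lifecycle; event names are illustrative labels.
# $1 = current blocked value (true or false); $2 = event.
next_block_state() {
  case "$2" in
    set_block | deny_with_block | owner_declines_with_block)
      echo true ;;
    delete_block | approve_request | owner_enables_connector)
      echo false ;;
    *)
      # Assumption: other events leave the state alone; blocks do not expire.
      echo "$1" ;;
  esac
}
```

The request's `status` is deliberately not an input, since a block is independent of it.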

**Accepted credentials:** an Admin API key with the `read:connectors` or `read:org_audit` scope, or a Compliance Access Key with the `read:compliance_org_data` scope. The `read:compliance_org_data` scope is accepted only while the Compliance API is enabled.

Every request must include the beta header `anthropic-beta: ce-connectors-2026-09-16`. A request without it returns `404`, exactly as if the endpoint did not exist. The Connectors API is in beta and is available to Claude Enterprise organizations only. It is not available to Claude Platform (Claude Console) organizations, or to organizations with HIPAA readiness enabled.

#### Query parameters

- `limit: optional number`

  Page size; default 20, max 1000.

  default: 20, minimum: 1, maximum: 1000

- `organization_id: optional string`

  The child organization to read instead of the organization the key was created in, given as its UUID or its `org_`-prefixed ID. This applies to a `read:compliance_org_data` or `read:org_audit` key created for all of a parent organization's linked organizations. A value in neither format returns `400`. An organization that is not a child of the key's parent, or where the Connectors API is not available, returns `404`. Any other key may pass only its own organization's ID; another organization's ID returns `404`. A key with no organization of its own must always pass `organization_id`.

- `page: optional string`

  Opaque cursor from a previous response's `next_page`.
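
A client can check `limit` and `organization_id` before sending a request. The sketch below builds the query string; the helper names are hypothetical.

```bash
# Hypothetical helper: succeeds for a UUID or an org_-prefixed ID.
is_org_id() {
  printf '%s\n' "$1" |
    grep -Eq '^(org_.+|[0-9A-Fa-f]{8}(-[0-9A-Fa-f]{4}){3}-[0-9A-Fa-f]{12})$'
}

# Hypothetical helper: prints the query string, or fails on an invalid value.
# Usage: list_blocks_query [LIMIT] [ORGANIZATION_ID]
list_blocks_query() {
  local limit="${1:-20}"
  local org="${2:-}"
  # limit must be an integer from 1 to 1000.
  case "$limit" in *[!0-9]*) return 1 ;; esac
  [ "$limit" -ge 1 ] && [ "$limit" -le 1000 ] || return 1
  if [ -n "$org" ]; then
    is_org_id "$org" || return 1
    printf 'limit=%s&organization_id=%s\n' "$limit" "$org"
  else
    printf 'limit=%s\n' "$limit"
  fi
}
```

This catches only malformed values. Whether the key may read the given organization is decided by the API.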

#### Headers

- `"anthropic-beta": array of AnthropicBeta`

  This endpoint is in beta: requests must send `ce-connectors-2026-09-16` in this header.

  - `string`

  - `"computer-use-2024-10-22"`

  - `"computer-use-2025-01-24"`

  - `"output-128k-2025-02-19"`

  - `"mcp-client-2025-04-04"`

  - `"mcp-client-2025-11-20"`

  - `"dev-full-thinking-2025-05-14"`

  - `"interleaved-thinking-2025-05-14"`

  - `"code-execution-2025-05-22"`

  - `"context-1m-2025-08-07"`

  - `"context-management-2025-06-27"`

  - `"model-context-window-exceeded-2025-08-26"`

  - `"fast-mode-2026-02-01"`

  - `"output-300k-2026-03-24"`

  - `"user-profiles-2026-03-24"`

  - `"user-profiles-2026-08-18"`

  - `"user-profiles-2026-09-04"`

  - `"advisor-tool-2026-03-01"`

  - `"managed-agents-2026-04-01"`

  - `"dreaming-2026-04-21"`

  - `"thinking-token-count-2026-05-13"`

  - `"server-side-fallback-2026-06-01"`

  - `"server-side-fallback-2026-07-01"`

  - `"fallback-credit-2026-06-01"`

  - `"fallback-credit-2026-07-01"`

  - `"agent-memory-2026-07-22"`

  - `"mid-conversation-tool-changes-2026-07-01"`

  - `"compact-2026-01-12"`

  - `"computer-use-2025-11-24"`

  - `"mcp-tunnels-2026-06-22"`

  - `"structured-outputs-2025-11-13"`

  - `"task-budgets-2026-03-13"`

  - `"thinking-display-updates-2026-08-18"`

  - `"mid-conversation-output-config-2026-07-01"`

  - `"thinking-binding-controls-2026-08-01"`

  - `"mid-conversation-system-clear-at-2026-08-21"`

  - `"compact-2026-09-04"`

  - `"inline-tools-2026-09-15"`

  - `"mcp-client-2026-09-15"`

  - `"ce-plugins-2026-09-01"`

  - `"spend-limit-reads-2026-09-26"`

  - `"telemetry-destinations-2026-08-11"`

  - `"webhooks-2026-10-07"`

  - `"admin-user-sign-out-2026-10-08"`

  - `"message-threads-2026-08-12"`

  - `"analytics-usage-cost-2026-08-24"`

  - `"experimental-claude-tag-2026-10-21"`

  - `"admin-ip-allowlist-2026-10-22"`

  - `"ce-claude-code-managed-settings-2026-10-06"`

  - `"ce-connectors-2026-09-16"`

  - `"ce-project-tags-2026-10-09"`

  - `"efs-2026-10-01"`

  - `"google-managed-data-controls-2026-09-01"`

  - `"mcp-client-2026-11-21"`

  - `"platform-efs-attestation-2026-11-05"`

  - `"resumption-2026-10-08"`

  - `"thinking-display-titles-2026-12-01"`

  - `"user-profiles-billing-2026-10-01"`

#### Returns

- `data: array of BetaConnectorRequestBlock`

  - `type: "connector_request_block"`

    Object type. Always `connector_request_block`.

    default: connector_request_block

  - `created_at: string`

    RFC 3339 datetime string: when the block was last set. Setting a block through this API when one is already present does not change this value, but an owner declining the connector with a block again in claude.ai updates it.

    format: date-time

  - `directory_connector: BetaDirectoryConnector`

    The blocked directory connector. When the connector directory does not show the listing to the organization, only `id` is set.

    - `type: "directory_connector"`

      Object type. Always `directory_connector`.

      default: directory_connector

    - `id: string`

      Tagged ID of the directory listing (`mcpd_` prefix). The same for every organization; distinct from the `mcpsrv_` ID an organization's enabled connector has.

    - `description: string or null`

      The listing's one-line description; null when the listing gives none, or once delisted.

    - `directory_url: string or null`

      The listing's page in the connector directory on claude.ai; null when the listing has no page yet, or once delisted.

    - `name: string or null`

      The listing's display name as members see it; when the directory no longer lists the connector, the last name the directory gave it, or null.

    - `url: string or null`

      The origin (`scheme://host[:port]`) of the server's URL, never its path or query; null when the listing has no fixed URL (none, or one chosen at enable time), or once delisted.

- `next_page: string or null`

  Token to pass as `page` in the next request to retrieve the next page of data.

#### Example

```bash
curl https://api.anthropic.com/v1/organizations/connector_request_blocks \
    -H 'anthropic-version: 2026-10-21' \
    -H 'anthropic-beta: ce-connectors-2026-09-16' \
    -H "Authorization: Bearer $ANTHROPIC_API_KEY"
```

##### Response (200)

```json
{
  "data": [
    {
      "created_at": "2019-12-27T18:11:19.117Z",
      "directory_connector": {
        "id": "id",
        "description": "description",
        "directory_url": "directory_url",
        "name": "name",
        "type": "directory_connector",
        "url": "url"
      },
      "type": "connector_request_block"
    }
  ],
  "next_page": "next_page"
}
```
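
To read every block, pass each response's `next_page` back as `page`. A minimal sketch follows, assuming that a `null` `next_page` marks the last page and that the cursor contains no escaped quotes; the function names are hypothetical, and a JSON parser is safer than `sed` for production use.

```bash
# Hypothetical helper: reads a JSON response on stdin and prints next_page.
# Prints nothing when next_page is null.
# Assumption: the cursor contains no escaped double quotes.
next_page_of() {
  tr -d '\n' |
    sed -n 's/.*"next_page"[[:space:]]*:[[:space:]]*"\([^"]*\)".*/\1/p'
}

# Hypothetical helper: prints the body of every page in order.
list_all_blocks() {
  local page=''
  local body
  while :; do
    # Send the page parameter only after the first request.
    if [ -n "$page" ]; then set -- --data-urlencode "page=$page"; else set --; fi
    # -G appends the encoded parameters to the URL as a query string.
    body=$(curl -fsS -G https://api.anthropic.com/v1/organizations/connector_request_blocks \
      --data-urlencode 'limit=1000' "$@" \
      -H 'anthropic-version: 2026-10-21' \
      -H 'anthropic-beta: ce-connectors-2026-09-16' \
      -H "Authorization: Bearer $ANTHROPIC_API_KEY") || return 1
    printf '%s\n' "$body"
    page=$(printf '%s' "$body" | next_page_of)
    # Assumption: no cursor means this was the last page.
    [ -n "$page" ] || return 0
  done
}
```

The cursor is opaque, so the sketch URL-encodes it rather than pasting it into the URL.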

### Get Connector Request Block

**GET** `/v1/organizations/connector_request_blocks/{directory_connector_id}`

Retrieve the organization's Connector Request Block for one directory connector.

Returns `404` when the connector is not blocked.

**Accepted credentials:** an Admin API key with the `read:connectors` or `read:org_audit` scope, or a Compliance Access Key with the `read:compliance_org_data` scope. The `read:compliance_org_data` scope is accepted only while the Compliance API is enabled.

Every request must include the beta header `anthropic-beta: ce-connectors-2026-09-16`. A request without it returns `404`, exactly as if the endpoint did not exist. The Connectors API is in beta and is available to Claude Enterprise organizations only. It is not available to Claude Platform (Claude Console) organizations, or to organizations with HIPAA readiness enabled.
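
The status code alone can tell you whether a connector is blocked. This is a minimal sketch, assuming the Connectors API is available to the organization; the function name and the labels it prints are hypothetical.

```bash
# Hypothetical helper: prints "blocked" or "not_blocked" for a mcpd_ ID.
block_status() {
  local code
  # Discard the body and capture only the HTTP status code.
  code=$(curl -sS -o /dev/null -w '%{http_code}' \
    "https://api.anthropic.com/v1/organizations/connector_request_blocks/$1" \
    -H 'anthropic-version: 2026-10-21' \
    -H 'anthropic-beta: ce-connectors-2026-09-16' \
    -H "Authorization: Bearer $ANTHROPIC_API_KEY") || return 1
  case "$code" in
    200) echo blocked ;;
    # Assumption: the Connectors API is available, so 404 means no block.
    404) echo not_blocked ;;
    *) echo "unexpected HTTP status $code" >&2; return 1 ;;
  esac
}
```

The beta header is fixed inside the function because a missing header also returns `404`, which would otherwise read as "not blocked".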

#### Path parameters

- `directory_connector_id: string`

  ID of the connector's listing in the connector directory (prefixed `mcpd_`), the same ID as `directory_connector.id` on Connector Requests and Connector Request Blocks.

#### Query parameters

- `organization_id: optional string`

  The child organization to read instead of the organization the key was created in, given as its UUID or its `org_`-prefixed ID. This applies to a `read:compliance_org_data` or `read:org_audit` key created for all of a parent organization's linked organizations. A value in neither format returns `400`. An organization that is not a child of the key's parent, or where the Connectors API is not available, returns `404`. Any other key may pass only its own organization's ID; another organization's ID returns `404`. A key with no organization of its own must always pass `organization_id`.

#### Headers

- `"anthropic-beta": array of AnthropicBeta`

  This endpoint is in beta: requests must send `ce-connectors-2026-09-16` in this header.

  - `string`

  - `"computer-use-2024-10-22"`

  - `"computer-use-2025-01-24"`

  - `"output-128k-2025-02-19"`

  - `"mcp-client-2025-04-04"`

  - `"mcp-client-2025-11-20"`

  - `"dev-full-thinking-2025-05-14"`

  - `"interleaved-thinking-2025-05-14"`

  - `"code-execution-2025-05-22"`

  - `"context-1m-2025-08-07"`

  - `"context-management-2025-06-27"`

  - `"model-context-window-exceeded-2025-08-26"`

  - `"fast-mode-2026-02-01"`

  - `"output-300k-2026-03-24"`

  - `"user-profiles-2026-03-24"`

  - `"user-profiles-2026-08-18"`

  - `"user-profiles-2026-09-04"`

  - `"advisor-tool-2026-03-01"`

  - `"managed-agents-2026-04-01"`

  - `"dreaming-2026-04-21"`

  - `"thinking-token-count-2026-05-13"`

  - `"server-side-fallback-2026-06-01"`

  - `"server-side-fallback-2026-07-01"`

  - `"fallback-credit-2026-06-01"`

  - `"fallback-credit-2026-07-01"`

  - `"agent-memory-2026-07-22"`

  - `"mid-conversation-tool-changes-2026-07-01"`

  - `"compact-2026-01-12"`

  - `"computer-use-2025-11-24"`

  - `"mcp-tunnels-2026-06-22"`

  - `"structured-outputs-2025-11-13"`

  - `"task-budgets-2026-03-13"`

  - `"thinking-display-updates-2026-08-18"`

  - `"mid-conversation-output-config-2026-07-01"`

  - `"thinking-binding-controls-2026-08-01"`

  - `"mid-conversation-system-clear-at-2026-08-21"`

  - `"compact-2026-09-04"`

  - `"inline-tools-2026-09-15"`

  - `"mcp-client-2026-09-15"`

  - `"ce-plugins-2026-09-01"`

  - `"spend-limit-reads-2026-09-26"`

  - `"telemetry-destinations-2026-08-11"`

  - `"webhooks-2026-10-07"`

  - `"admin-user-sign-out-2026-10-08"`

  - `"message-threads-2026-08-12"`

  - `"analytics-usage-cost-2026-08-24"`

  - `"experimental-claude-tag-2026-10-21"`

  - `"admin-ip-allowlist-2026-10-22"`

  - `"ce-claude-code-managed-settings-2026-10-06"`

  - `"ce-connectors-2026-09-16"`

  - `"ce-project-tags-2026-10-09"`

  - `"efs-2026-10-01"`

  - `"google-managed-data-controls-2026-09-01"`

  - `"mcp-client-2026-11-21"`

  - `"platform-efs-attestation-2026-11-05"`

  - `"resumption-2026-10-08"`

  - `"thinking-display-titles-2026-12-01"`

  - `"user-profiles-billing-2026-10-01"`

#### Returns

- `BetaConnectorRequestBlock object`

  Stops the organization's members from asking for one directory connector. It has
  no ID of its own and is addressed by `directory_connector.id`.

  - `type: "connector_request_block"`

    Object type. Always `connector_request_block`.

    default: connector_request_block

  - `created_at: string`

    RFC 3339 datetime string: when the block was last set. Setting a block through this API when one is already present does not change this value, but an owner declining the connector with a block again in claude.ai updates it.

    format: date-time

  - `directory_connector: BetaDirectoryConnector`

    The blocked directory connector. When the connector directory does not show the listing to the organization, only `id` is set.

    - `type: "directory_connector"`

      Object type. Always `directory_connector`.

      default: directory_connector

    - `id: string`

      Tagged ID of the directory listing (`mcpd_` prefix). The same for every organization; distinct from the `mcpsrv_` ID an organization's enabled connector has.

    - `description: string or null`

      The listing's one-line description; null when the listing gives none, or once delisted.

    - `directory_url: string or null`

      The listing's page in the connector directory on claude.ai; null when the listing has no page yet, or once delisted.

    - `name: string or null`

      The listing's display name as members see it; when the directory no longer lists the connector, the last name the directory gave it, or null.

    - `url: string or null`

      The origin (`scheme://host[:port]`) of the server's URL, never its path or query; null when the listing has no fixed URL (none, or one chosen at enable time), or once delisted.

#### Example

```bash
curl "https://api.anthropic.com/v1/organizations/connector_request_blocks/$DIRECTORY_CONNECTOR_ID" \
    -H 'anthropic-version: 2026-10-21' \
    -H 'anthropic-beta: ce-connectors-2026-09-16' \
    -H "Authorization: Bearer $ANTHROPIC_API_KEY"
```

##### Response (200)

```json
{
  "created_at": "2019-12-27T18:11:19.117Z",
  "directory_connector": {
    "id": "id",
    "description": "description",
    "directory_url": "directory_url",
    "name": "name",
    "type": "directory_connector",
    "url": "url"
  },
  "type": "connector_request_block"
}
```

### Set Connector Request Block

**POST** `/v1/organizations/connector_request_blocks/{directory_connector_id}`

Block one directory connector for the organization, whether or not any member asked
for it.

Members can no longer ask for the connector, and every member waiting on it is denied,
as with the Deny Connector Request endpoint. The block is set regardless of the
Connector Request's `status`. A block that is already present is returned unchanged.
This endpoint can block only a connector that the connector directory lists and shows
to the organization; any other connector returns `404`. To block a connector that the
directory no longer shows, deny its Connector Request with `block`. A block on a
connector that the organization has enabled takes effect once the connector is removed.

Setting a block happens in steps that each take effect on their own. A `503` means the
call may have stopped partway: members it denied stay denied, no block was recorded,
and repeating the call finishes the work. A `503` with error code `block_not_recorded`
means that every waiting member was denied but the block was not recorded; repeat the
call to finish. If the directory has stopped showing the connector in the meantime, the
repeated call returns `404`; deny its Connector Request with `block` to set the block
instead.
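
Because an existing block is returned as it is, repeating the call after a `503` is safe. A minimal retry sketch follows; the function name, the printed labels, the five attempts, and the `RETRY_DELAY` variable are assumptions rather than API requirements.

```bash
# Hypothetical helper: sets a block, repeating the call on 503.
# Prints "set" on success and "not_listed" when the API returns 404.
set_block() {
  local attempt code
  # Assumption: five attempts with a linearly growing delay.
  for attempt in 1 2 3 4 5; do
    code=$(curl -sS -o /dev/null -w '%{http_code}' \
      "https://api.anthropic.com/v1/organizations/connector_request_blocks/$1" \
      -X POST \
      -H 'Content-Length: 0' \
      -H 'anthropic-version: 2026-10-21' \
      -H 'anthropic-beta: ce-connectors-2026-09-16' \
      -H "Authorization: Bearer $ANTHROPIC_API_KEY") || return 1
    case "$code" in
      200) echo set; return 0 ;;
      # The call may have stopped partway; wait, then repeat it.
      503) sleep $((attempt * ${RETRY_DELAY:-2})) ;;
      # The directory does not show the connector; repeating will not help.
      404) echo not_listed; return 2 ;;
      *) echo "unexpected HTTP status $code" >&2; return 1 ;;
    esac
  done
  echo 'still 503 after 5 attempts' >&2
  return 1
}
```

On `not_listed`, the caller would fall back to denying the Connector Request with `block`.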

**Accepted credentials:** an Admin API key with the `write:connector_requests` scope.

Every request must include the beta header `anthropic-beta: ce-connectors-2026-09-16`. A request without it returns `404`, exactly as if the endpoint did not exist. The Connectors API is in beta and is available to Claude Enterprise organizations only. It is not available to Claude Platform (Claude Console) organizations, or to organizations with HIPAA readiness enabled.

#### Path parameters

- `directory_connector_id: string`

  ID of the connector's listing in the connector directory (prefixed `mcpd_`), the same ID as `directory_connector.id` on Connector Requests and Connector Request Blocks.

#### Headers

- `"anthropic-beta": array of AnthropicBeta`

  This endpoint is in beta: requests must send `ce-connectors-2026-09-16` in this header.

  - `string`

  - `"computer-use-2024-10-22"`

  - `"computer-use-2025-01-24"`

  - `"output-128k-2025-02-19"`

  - `"mcp-client-2025-04-04"`

  - `"mcp-client-2025-11-20"`

  - `"dev-full-thinking-2025-05-14"`

  - `"interleaved-thinking-2025-05-14"`

  - `"code-execution-2025-05-22"`

  - `"context-1m-2025-08-07"`

  - `"context-management-2025-06-27"`

  - `"model-context-window-exceeded-2025-08-26"`

  - `"fast-mode-2026-02-01"`

  - `"output-300k-2026-03-24"`

  - `"user-profiles-2026-03-24"`

  - `"user-profiles-2026-08-18"`

  - `"user-profiles-2026-09-04"`

  - `"advisor-tool-2026-03-01"`

  - `"managed-agents-2026-04-01"`

  - `"dreaming-2026-04-21"`

  - `"thinking-token-count-2026-05-13"`

  - `"server-side-fallback-2026-06-01"`

  - `"server-side-fallback-2026-07-01"`

  - `"fallback-credit-2026-06-01"`

  - `"fallback-credit-2026-07-01"`

  - `"agent-memory-2026-07-22"`

  - `"mid-conversation-tool-changes-2026-07-01"`

  - `"compact-2026-01-12"`

  - `"computer-use-2025-11-24"`

  - `"mcp-tunnels-2026-06-22"`

  - `"structured-outputs-2025-11-13"`

  - `"task-budgets-2026-03-13"`

  - `"thinking-display-updates-2026-08-18"`

  - `"mid-conversation-output-config-2026-07-01"`

  - `"thinking-binding-controls-2026-08-01"`

  - `"mid-conversation-system-clear-at-2026-08-21"`

  - `"compact-2026-09-04"`

  - `"inline-tools-2026-09-15"`

  - `"mcp-client-2026-09-15"`

  - `"ce-plugins-2026-09-01"`

  - `"spend-limit-reads-2026-09-26"`

  - `"telemetry-destinations-2026-08-11"`

  - `"webhooks-2026-10-07"`

  - `"admin-user-sign-out-2026-10-08"`

  - `"message-threads-2026-08-12"`

  - `"analytics-usage-cost-2026-08-24"`

  - `"experimental-claude-tag-2026-10-21"`

  - `"admin-ip-allowlist-2026-10-22"`

  - `"ce-claude-code-managed-settings-2026-10-06"`

  - `"ce-connectors-2026-09-16"`

  - `"ce-project-tags-2026-10-09"`

  - `"efs-2026-10-01"`

  - `"google-managed-data-controls-2026-09-01"`

  - `"mcp-client-2026-11-21"`

  - `"platform-efs-attestation-2026-11-05"`

  - `"resumption-2026-10-08"`

  - `"thinking-display-titles-2026-12-01"`

  - `"user-profiles-billing-2026-10-01"`

#### Returns

- `BetaConnectorRequestBlock object`

  Stops the organization's members from asking for one directory connector. It has
  no ID of its own and is addressed by `directory_connector.id`.

  - `type: "connector_request_block"`

    Object type. Always `connector_request_block`.

    default: connector_request_block

  - `created_at: string`

    RFC 3339 datetime string: when the block was last set. Setting a block through this API when one is already present does not change this value, but an owner declining the connector with a block again in claude.ai updates it.

    format: date-time

  - `directory_connector: BetaDirectoryConnector`

    The blocked directory connector. When the connector directory does not show the listing to the organization, only `id` is set.

    - `type: "directory_connector"`

      Object type. Always `directory_connector`.

      default: directory_connector

    - `id: string`

      Tagged ID of the directory listing (`mcpd_` prefix). The same for every organization; distinct from the `mcpsrv_` ID an organization's enabled connector has.

    - `description: string or null`

      The listing's one-line description; null when the listing gives none, or once delisted.

    - `directory_url: string or null`

      The listing's page in the connector directory on claude.ai; null when the listing has no page yet, or once delisted.

    - `name: string or null`

      The listing's display name as members see it; when the directory no longer lists the connector, the last name the directory gave it, or null.

    - `url: string or null`

      The origin (`scheme://host[:port]`) of the server's URL, never its path or query; null when the listing has no fixed URL (none, or one chosen at enable time), or once delisted.

#### Errors

Any method can also return the general [HTTP errors](https://platform.claude.com/docs/en/api/errors?sdk=http).

Each code below is the value of `error.details.error_code` in the response body.

- `sandbox_egress_restricted` (HTTP status 403)

  The request came from a Claude sandbox with restricted network access, which is not allowed to make this request. Send it from outside the sandbox, or from a sandbox with unrestricted network access.

- `block_not_recorded` (HTTP status 503)

  The members waiting on the connector were denied, but the Connector Request Block could not be recorded. Repeat the request to finish.
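
A client can branch on `error.details.error_code` to choose its next step. This is a minimal sketch, assuming `error_code` appears at most once as a key in the body; the function names and the printed actions are hypothetical.

```bash
# Hypothetical helper: reads an error body on stdin and prints its error_code.
# Assumption: "error_code" appears at most once as a key in the body.
error_code_of() {
  tr -d '\n' |
    sed -n 's/.*"error_code"[[:space:]]*:[[:space:]]*"\([^"]*\)".*/\1/p'
}

# Hypothetical helper: reads an error body on stdin and prints an action label.
next_step() {
  case "$(error_code_of)" in
    sandbox_egress_restricted) echo resend_outside_sandbox ;;
    block_not_recorded) echo repeat_request ;;
    # No code, or a code not listed for this method.
    *) echo see_general_http_errors ;;
  esac
}
```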

#### Example

```bash
curl "https://api.anthropic.com/v1/organizations/connector_request_blocks/$DIRECTORY_CONNECTOR_ID" \
    -X POST \
    -H 'Content-Length: 0' \
    -H 'anthropic-version: 2026-10-21' \
    -H 'anthropic-beta: ce-connectors-2026-09-16' \
    -H "Authorization: Bearer $ANTHROPIC_API_KEY"
```

##### Response (200)

```json
{
  "created_at": "2019-12-27T18:11:19.117Z",
  "directory_connector": {
    "id": "id",
    "description": "description",
    "directory_url": "directory_url",
    "name": "name",
    "type": "directory_connector",
    "url": "url"
  },
  "type": "connector_request_block"
}
```

### Delete Connector Request Block

**DELETE** `/v1/organizations/connector_request_blocks/{directory_connector_id}`

Remove the organization's Connector Request Block for one directory connector, so that
members can ask for the connector again.

Nothing else changes: members waiting on the connector keep waiting, and the connector
is not enabled. Returns `404` when the connector is not blocked, including when its
block was already removed.
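
A script that only needs the connector to end up unblocked can treat `404` as success. A minimal sketch follows, assuming the ID is correct and the Connectors API is available to the organization; the function name is hypothetical.

```bash
# Hypothetical helper: succeeds when the connector has no block afterward.
ensure_unblocked() {
  local code
  code=$(curl -sS -o /dev/null -w '%{http_code}' \
    "https://api.anthropic.com/v1/organizations/connector_request_blocks/$1" \
    -X DELETE \
    -H 'anthropic-version: 2026-10-21' \
    -H 'anthropic-beta: ce-connectors-2026-09-16' \
    -H "Authorization: Bearer $ANTHROPIC_API_KEY") || return 1
  case "$code" in
    # 200: removed now. 404: assumed to mean there was no block to remove.
    200 | 404) return 0 ;;
    *) echo "unexpected HTTP status $code" >&2; return 1 ;;
  esac
}
```

With this handling, running the script twice gives the same result as running it once.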

**Accepted credentials:** an Admin API key with the `write:connector_requests` scope.

Every request must include the beta header `anthropic-beta: ce-connectors-2026-09-16`. A request without it returns `404`, exactly as if the endpoint did not exist. The Connectors API is in beta and is available to Claude Enterprise organizations only. It is not available to Claude Platform (Claude Console) organizations, or to organizations with HIPAA readiness enabled.

#### Path parameters

- `directory_connector_id: string`

  ID of the connector's listing in the connector directory (prefixed `mcpd_`), the same ID as `directory_connector.id` on Connector Requests and Connector Request Blocks.

#### Headers

- `"anthropic-beta": array of AnthropicBeta`

  This endpoint is in beta: requests must send `ce-connectors-2026-09-16` in this header.

  - `string`

  - `"computer-use-2024-10-22"`

  - `"computer-use-2025-01-24"`

  - `"output-128k-2025-02-19"`

  - `"mcp-client-2025-04-04"`

  - `"mcp-client-2025-11-20"`

  - `"dev-full-thinking-2025-05-14"`

  - `"interleaved-thinking-2025-05-14"`

  - `"code-execution-2025-05-22"`

  - `"context-1m-2025-08-07"`

  - `"context-management-2025-06-27"`

  - `"model-context-window-exceeded-2025-08-26"`

  - `"fast-mode-2026-02-01"`

  - `"output-300k-2026-03-24"`

  - `"user-profiles-2026-03-24"`

  - `"user-profiles-2026-08-18"`

  - `"user-profiles-2026-09-04"`

  - `"advisor-tool-2026-03-01"`

  - `"managed-agents-2026-04-01"`

  - `"dreaming-2026-04-21"`

  - `"thinking-token-count-2026-05-13"`

  - `"server-side-fallback-2026-06-01"`

  - `"server-side-fallback-2026-07-01"`

  - `"fallback-credit-2026-06-01"`

  - `"fallback-credit-2026-07-01"`

  - `"agent-memory-2026-07-22"`

  - `"mid-conversation-tool-changes-2026-07-01"`

  - `"compact-2026-01-12"`

  - `"computer-use-2025-11-24"`

  - `"mcp-tunnels-2026-06-22"`

  - `"structured-outputs-2025-11-13"`

  - `"task-budgets-2026-03-13"`

  - `"thinking-display-updates-2026-08-18"`

  - `"mid-conversation-output-config-2026-07-01"`

  - `"thinking-binding-controls-2026-08-01"`

  - `"mid-conversation-system-clear-at-2026-08-21"`

  - `"compact-2026-09-04"`

  - `"inline-tools-2026-09-15"`

  - `"mcp-client-2026-09-15"`

  - `"ce-plugins-2026-09-01"`

  - `"spend-limit-reads-2026-09-26"`

  - `"telemetry-destinations-2026-08-11"`

  - `"webhooks-2026-10-07"`

  - `"admin-user-sign-out-2026-10-08"`

  - `"message-threads-2026-08-12"`

  - `"analytics-usage-cost-2026-08-24"`

  - `"experimental-claude-tag-2026-10-21"`

  - `"admin-ip-allowlist-2026-10-22"`

  - `"ce-claude-code-managed-settings-2026-10-06"`

  - `"ce-connectors-2026-09-16"`

  - `"ce-project-tags-2026-10-09"`

  - `"efs-2026-10-01"`

  - `"google-managed-data-controls-2026-09-01"`

  - `"mcp-client-2026-11-21"`

  - `"platform-efs-attestation-2026-11-05"`

  - `"resumption-2026-10-08"`

  - `"thinking-display-titles-2026-12-01"`

  - `"user-profiles-billing-2026-10-01"`

#### Returns

- `BetaDeletedConnectorRequestBlock object`

  - `type: "connector_request_block_deleted"`

    Object type. Always `connector_request_block_deleted`.

    default: connector_request_block_deleted

  - `directory_connector_id: string`

    The directory connector whose block was removed (prefixed `mcpd_`).

#### Errors

Any method can also return the general [HTTP errors](https://platform.claude.com/docs/en/api/errors?sdk=http).

Each code below is the value of `error.details.error_code` in the response body.

- `sandbox_egress_restricted` (HTTP status 403)

  The request came from a Claude sandbox with restricted network access, which is not allowed to make this request. Send it from outside the sandbox, or from a sandbox with unrestricted network access.

#### Example

```bash
curl "https://api.anthropic.com/v1/organizations/connector_request_blocks/$DIRECTORY_CONNECTOR_ID" \
    -X DELETE \
    -H 'anthropic-version: 2026-10-21' \
    -H 'anthropic-beta: ce-connectors-2026-09-16' \
    -H "Authorization: Bearer $ANTHROPIC_API_KEY"
```

##### Response (200)

```json
{
  "directory_connector_id": "directory_connector_id",
  "type": "connector_request_block_deleted"
}
```

## Organization › Telemetry Destinations

### Create a Telemetry Destination

**POST** `/v1/organizations/telemetry_destinations`

Register an OpenTelemetry destination for the organization.

The destination starts in state `enabled`. An organization can have at most 10 destinations, including disabled ones.

See the [OpenTelemetry export guide](https://platform.claude.com/docs/en/manage-claude/opentelemetry/api?sdk=http#add-a-destination) to learn more about adding a destination.
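
As an illustration, the sketch below registers a destination that covers one workspace and sends an `authorization` header to the collector. The function names are hypothetical. It assumes that the arguments need no JSON escaping.

```bash
# Hypothetical helper: prints the request body.
# Usage: destination_body ENDPOINT_URL WORKSPACE_ID COLLECTOR_AUTH
# Assumption: no argument contains a double quote or a backslash.
destination_body() {
  printf '{"endpoint_url":"%s",' "$1"
  printf '"workspaces":{"type":"include","workspace_ids":["%s"]},' "$2"
  printf '"headers":{"authorization":"%s"}}\n' "$3"
}

# Hypothetical helper: posts the body and prints the created destination.
create_destination() {
  destination_body "$1" "$2" "$3" |
    curl -fsS https://api.anthropic.com/v1/organizations/telemetry_destinations \
      -H 'Content-Type: application/json' \
      -H 'anthropic-version: 2026-10-21' \
      -H "Authorization: Bearer $ANTHROPIC_API_KEY" \
      --data-binary @-
}
```

The body leaves `traces` out, so every trace setting takes its default.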

#### Headers

- `"anthropic-version": optional string`

  The version of the Claude API you want to use.

  Read more about versioning and our version history [here](https://platform.claude.com/docs/en/api/versioning?sdk=http).

- `"anthropic-beta": optional array of AnthropicBeta`

  Optional header to specify the beta version(s) you want to use.

  - `string`

  - `"computer-use-2024-10-22"`

  - `"computer-use-2025-01-24"`

  - `"output-128k-2025-02-19"`

  - `"mcp-client-2025-04-04"`

  - `"mcp-client-2025-11-20"`

  - `"dev-full-thinking-2025-05-14"`

  - `"interleaved-thinking-2025-05-14"`

  - `"code-execution-2025-05-22"`

  - `"context-1m-2025-08-07"`

  - `"context-management-2025-06-27"`

  - `"model-context-window-exceeded-2025-08-26"`

  - `"fast-mode-2026-02-01"`

  - `"output-300k-2026-03-24"`

  - `"user-profiles-2026-03-24"`

  - `"user-profiles-2026-08-18"`

  - `"user-profiles-2026-09-04"`

  - `"advisor-tool-2026-03-01"`

  - `"managed-agents-2026-04-01"`

  - `"dreaming-2026-04-21"`

  - `"thinking-token-count-2026-05-13"`

  - `"server-side-fallback-2026-06-01"`

  - `"server-side-fallback-2026-07-01"`

  - `"fallback-credit-2026-06-01"`

  - `"fallback-credit-2026-07-01"`

  - `"agent-memory-2026-07-22"`

  - `"mid-conversation-tool-changes-2026-07-01"`

  - `"compact-2026-01-12"`

  - `"computer-use-2025-11-24"`

  - `"mcp-tunnels-2026-06-22"`

  - `"structured-outputs-2025-11-13"`

  - `"task-budgets-2026-03-13"`

  - `"thinking-display-updates-2026-08-18"`

  - `"mid-conversation-output-config-2026-07-01"`

  - `"thinking-binding-controls-2026-08-01"`

  - `"mid-conversation-system-clear-at-2026-08-21"`

  - `"compact-2026-09-04"`

  - `"inline-tools-2026-09-15"`

  - `"mcp-client-2026-09-15"`

  - `"ce-plugins-2026-09-01"`

  - `"spend-limit-reads-2026-09-26"`

  - `"telemetry-destinations-2026-08-11"`

  - `"webhooks-2026-10-07"`

  - `"admin-user-sign-out-2026-10-08"`

  - `"message-threads-2026-08-12"`

  - `"analytics-usage-cost-2026-08-24"`

  - `"experimental-claude-tag-2026-10-21"`

  - `"admin-ip-allowlist-2026-10-22"`

  - `"ce-claude-code-managed-settings-2026-10-06"`

  - `"ce-connectors-2026-09-16"`

  - `"ce-project-tags-2026-10-09"`

  - `"efs-2026-10-01"`

  - `"google-managed-data-controls-2026-09-01"`

  - `"mcp-client-2026-11-21"`

  - `"platform-efs-attestation-2026-11-05"`

  - `"resumption-2026-10-08"`

  - `"thinking-display-titles-2026-12-01"`

  - `"user-profiles-billing-2026-10-01"`

#### Body parameters

- `endpoint_url: string`

  The base URL of your collector's OTLP/HTTP endpoint, for example `https://gateway.example.com`.

  The URL must use `https` and a hostname, not an IP address. The port, if given, must be 443. The URL must not contain a query string, a fragment, or a username and password. At most 2,048 characters.

  A path prefix, such as `/otlp`, is allowed. Don't include the per-signal path (`/v1/traces`), because the API appends it on delivery. If your collector takes traces on another path, also set `traces.endpoint_url`.

  minLength: 1, maxLength: 2048

- `workspaces: BetaTelemetryDestinationWorkspacesParams`

  Which of the organization's workspaces the destination covers.

  - `BetaTelemetryDestinationWorkspacesAllParams object`

    Cover every workspace of the organization. Doesn't take `workspace_ids`.

    An update that sets `all` empties the destination's workspace list.

    - `type: "all"`

  - `BetaTelemetryDestinationWorkspacesIncludeParams object`

    Cover only the workspaces on the list.

    - `type: "include"`

    - `workspace_ids: optional array of string`

      The IDs of the workspaces on the destination's list (`wrkspc_...`). At most 100 per request.

      On create, these workspaces become the destination's list. If you leave `workspace_ids` out, the list starts empty. If the API refuses one of the IDs, it doesn't create the destination.

      On update, `workspace_ids` replaces the whole list. A workspace that stays on the list keeps its entry and its `created_at`. An empty array empties the list. If you leave `workspace_ids` out and the type stays the same, the list doesn't change. If you leave it out and the type changes, the new list starts empty. After a change to `include` without `workspace_ids`, the destination doesn't cover any workspace until one is added. After a change to `exclude` without `workspace_ids`, it covers every workspace.

      An ID sent more than once is added once. An archived workspace can't be added to a list. An update can keep an archived workspace that is already on the list.

  - `BetaTelemetryDestinationWorkspacesExcludeParams object`

    Cover every workspace of the organization except the workspaces on the list.

    - `type: "exclude"`

    - `workspace_ids: optional array of string`

      The IDs of the workspaces on the destination's list (`wrkspc_...`). At most 100 per request.

      On create, these workspaces become the destination's list. If you leave `workspace_ids` out, the list starts empty. If the API refuses one of the IDs, it doesn't create the destination.

      On update, `workspace_ids` replaces the whole list. A workspace that stays on the list keeps its entry and its `created_at`. An empty array empties the list. If you leave `workspace_ids` out and the type stays the same, the list doesn't change. If you leave it out and the type changes, the new list starts empty. After a change to `include` without `workspace_ids`, the destination doesn't cover any workspace until one is added. After a change to `exclude` without `workspace_ids`, it covers every workspace.

      An ID sent more than once is added once. An archived workspace can't be added to a list. An update can keep an archived workspace that is already on the list.

- `display_name: optional string or null`

  Human-readable name for the destination. Optional. 1 to 255 characters.

- `headers: optional map[string]`

  Request headers that the API sends with every delivery, typically your collector's authentication header (for example `authorization`).

  The API never returns the values. Reads show only `header_names`.

  At most 20 headers. Names are at most 128 characters. Two names can't differ only in case. Values are printable ASCII, at most 4,096 characters, and can't begin or end with a space. Names and values together are at most 16,384 bytes.

  Reserved names are rejected, for example `host`, `cookie`, `user-agent`, and names that start with `content-`, `proxy-`, `x-forwarded-`, or `anthropic-`. For this check, `_` in a name counts as `-`.

- `traces: optional BetaTelemetryDestinationTracesParams or null`

  The settings for the traces that the destination receives. If you leave it out, every setting takes its default.

  - `content_mode: optional BetaTelemetryDestinationContentMode or null`

    What the exported spans contain. Defaults to `metadata_only` on create.

    On update, `null` sets `metadata_only`.

    - `"metadata_only"`

      The spans contain identifiers, timing, status, token counts, and similar metadata. They don't contain prompt text, completion text, or tool inputs and outputs.

    - `"content"`

      The spans contain the same metadata as `metadata_only`, plus message and tool content.

      An organization under a data-handling restriction, such as HIPAA, can't choose this mode. The API exports only metadata for such an organization, even to a destination that is already set to `content`.

  - `enabled: optional boolean`

    Whether the destination receives traces. Defaults to `true` on create. It can't be `null`.

  - `endpoint_url: optional string or null`

    The full URL of your collector's traces endpoint, for a collector that takes traces on a path other than `/v1/traces`. The API posts traces to it exactly as given and appends nothing.

    The rules for the destination's `endpoint_url` also apply here, except that any path is allowed. The URL must have the same scheme, host, and port as the destination's `endpoint_url`. At most 2,048 characters.

    On create, `null` is the same as leaving it out. On update, `null` removes it, and the API then posts traces to the destination's `endpoint_url` with `/v1/traces` appended. Changing only this URL keeps the registered headers.

    maxLength: 2048

  - `max_content_bytes: optional number or null`

    The maximum number of bytes of content that one exported span can contain, from 1 up to the API's maximum. `null` sets no bound of its own, so only the API's maximum applies.

    On create, leaving it out is the same as `null`. The error for a value above the maximum states the maximum.

    format: int32
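
The `headers` limits above can be checked before you send a request. This is a minimal sketch, not the API's validator: `check_headers` is a hypothetical helper, and it knows only the reserved names listed on this page (which are examples, not the full set).

```bash
# Hypothetical helper. Usage: check_headers NAME VALUE [NAME VALUE ...]
# The body runs in a subshell, so its variables and locale don't leak out.
check_headers() (
  export LC_ALL=C  # count bytes and limit [:print:] to ASCII
  fail() { printf '%s\n' "$1" >&2; exit 1; }

  [ $(($# % 2)) -eq 0 ] || fail 'expected NAME VALUE pairs'
  [ $(($# / 2)) -le 20 ] || fail 'more than 20 headers'

  total=0
  seen=' '
  while [ "$#" -gt 0 ]; do
    name=$1
    value=$2
    shift 2
    lower=$(printf '%s' "$name" | tr 'A-Z' 'a-z')
    dashed=$(printf '%s' "$name" | tr '_' '-')  # `_` counts as `-` for reserved names

    [ "${#name}" -le 128 ] || fail "name too long: $name"
    case $seen in
      *" $lower "*) fail "duplicate name, ignoring case: $name" ;;
    esac
    seen="$seen$lower "

    # Only the documented examples are listed.
    case $dashed in
      host | cookie | user-agent | content-* | proxy-* | x-forwarded-* | anthropic-*)
        fail "reserved name: $name" ;;
    esac

    # Error messages name the header but never print its value.
    [ "${#value}" -le 4096 ] || fail "value too long: $name"
    case $value in
      *[![:print:]]*) fail "value is not printable ASCII: $name" ;;
      ' '* | *' ') fail "value begins or ends with a space: $name" ;;
    esac

    total=$((total + ${#name} + ${#value}))
  done
  [ "$total" -le 16384 ] || fail 'names and values exceed 16,384 bytes'
)

check_headers authorization 'Bearer example-token' && echo 'headers look valid'
```

A pass here doesn't guarantee that the API accepts the headers, because the API can reserve names that this page doesn't list.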

#### Returns

- `BetaTelemetryDestination object`

  An OpenTelemetry destination: an OTLP/HTTP endpoint, the request headers sent with every delivery to it, what the exported spans contain, and which workspaces it covers. A destination belongs to an organization. A workspace's spans go to every enabled destination that covers it.

  - `type: "telemetry_destination"`

  - `id: string`

    The unique ID of the destination (`tdst_...`).

  - `created_at: string`

    Time the destination was created.

    format: date-time

  - `delivery_health: BetaTelemetryDestinationDeliveryHealth`

    The most recent delivery results for this destination.

    - `traces: BetaTelemetryDestinationSignalDeliveryHealth`

      The most recent span delivery results for this destination.

      - `last_error: string or null`

        A message that describes the most recent failed delivery to the destination, or `null` if no delivery has failed yet.

        Examples are `temporary DNS failure`, `TLS failure`, `timeout`, `connection failure`, `invalid address`, `HTTP error (status 503)`, and `redirect (status 301)`. The message is `invalid address` both for a hostname that doesn't exist and for an address that isn't publicly routable. The message never contains the endpoint's response body, a header value, a network address, or TLS details.

        `last_error` and `last_error_at` always change together. A later successful delivery doesn't clear them. If `last_success_at` is later than `last_error_at`, a delivery has succeeded since this failure.

        See the [OpenTelemetry export guide](https://platform.claude.com/docs/en/manage-claude/opentelemetry/api?sdk=http#delivery-errors) to learn the likely cause of each error.

      - `last_error_at: string or null`

        Time of the failure that `last_error` describes, or `null` if no delivery has failed yet. Changes together with `last_error`.

        format: date-time

      - `last_success_at: string or null`

        Time of the most recent successful delivery to the destination, or `null` if no delivery has succeeded yet.

        format: date-time

  - `display_name: string or null`

    Human-readable name for the destination, or `null` if none was set.

  - `endpoint_url: string`

    The base URL of the destination's OTLP/HTTP endpoint, exactly as registered.

    The API appends the per-signal path, such as `/v1/traces`, on delivery, unless `traces.endpoint_url` is set.

  - `header_names: array of string`

    Names of the registered request headers. Header values are write-only and are never returned.

  - `state: BetaTelemetryDestinationState`

    Whether the destination receives deliveries.

    - `BetaTelemetryDestinationStateEnabled object`

      The telemetry destination receives the spans of the workspaces that it covers.

      - `type: "enabled"`

    - `BetaTelemetryDestinationStateDisabled object`

      The API doesn't deliver anything to the telemetry destination.

      Spans produced while it is disabled aren't delivered later.

      - `type: "disabled"`

      - `reason: BetaTelemetryDestinationDisabledReason`

        Whether a caller or the API disabled the destination and, when the API did, why. Read-only.

        - `BetaTelemetryDestinationDisabledReasonCaller object`

          A caller disabled the destination with an update that set `state` to `disabled`.

          - `type: "caller"`

        - `BetaTelemetryDestinationDisabledReasonSustainedFailure object`

          The API disabled the destination because deliveries to it kept failing, with no successful delivery in between, for longer than a threshold. Anthropic configures the threshold, and it is not part of this contract. If the most recent failure was an invalid address, the reason is `invalid_address` instead.

          - `type: "sustained_failure"`

        - `BetaTelemetryDestinationDisabledReasonInvalidAddress object`

          The API disabled the destination because deliveries to it failed for longer than the `sustained_failure` threshold, and the most recent failure was an invalid address.

          An address is invalid when the DNS answer says that the endpoint's hostname doesn't exist or has no address, or when the address that the API would connect to is reserved or isn't publicly routable, for example a loopback, link-local, private-network, or cloud-metadata address. The API doesn't connect to such an address. It retries the delivery a bounded number of times, as it does after a timeout. A DNS lookup that times out or gets a server failure counts as a temporary DNS failure, not an invalid address.

          - `type: "invalid_address"`

        - `BetaTelemetryDestinationDisabledReasonRedirect object`

          The API disabled the destination because the endpoint answered a delivery with a 3xx status. Redirects are never followed, and one such answer disables the destination at once.

          - `type: "redirect"`

  - `traces: BetaTelemetryDestinationTraces`

    The destination's settings for the traces it receives.

    - `content_mode: BetaTelemetryDestinationContentMode`

      What the exported spans contain.

      - `"metadata_only"`

        The spans contain identifiers, timing, status, token counts, and similar metadata. They don't contain prompt text, completion text, or tool inputs and outputs.

      - `"content"`

        The spans contain the same metadata as `metadata_only`, plus message and tool content.

        An organization with a data-handling restriction, such as under HIPAA, can't choose this mode. The API exports only metadata for such an organization, even to a destination whose `content_mode` is already `content`.

    - `enabled: boolean`

      Whether the destination receives traces. A destination whose `enabled` is `false` keeps its other settings.

    - `endpoint_url: string or null`

      The full URL that the API posts traces to, exactly as registered, or `null` if the destination doesn't have one.

      When it is `null`, the API posts traces to the destination's `endpoint_url` with `/v1/traces` appended.

    - `max_content_bytes: number or null`

      The maximum number of bytes of content that one exported span can contain, or `null` if only the API's maximum applies.

      Content means model prompts and responses, and tool inputs and outputs. The API shortens longer content to this size before it delivers the span. A destination whose `content_mode` is `metadata_only` keeps this value, which takes effect once `content_mode` is `content`.

      format: int32

  - `updated_at: string`

    Time of the last change to the destination's configuration or state. Changes to `delivery_health` don't change `updated_at`.

    An update that sets a header value always changes `updated_at`, even when the value is the same as before. An update that changes the workspace list also changes it, but adding or removing a single workspace outside of an update doesn't.

    format: date-time

  - `workspaces: BetaTelemetryDestinationWorkspaces`

    Which of the organization's workspaces the destination covers.

    - `BetaTelemetryDestinationWorkspacesAll object`

      The destination covers every workspace of the organization, including the default workspace, archived workspaces, and workspaces created later. It doesn't have a list.

      - `type: "all"`

    - `BetaTelemetryDestinationWorkspacesInclude object`

      The destination covers the workspaces on its list, and no others.

      - `type: "include"`

    - `BetaTelemetryDestinationWorkspacesExclude object`

      The destination covers every workspace of the organization except the workspaces on its list. A workspace created later is covered until it is added to the list.

      - `type: "exclude"`
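
The `state`, `traces.enabled`, and two `endpoint_url` fields together decide whether and where spans are posted. The sketch below mirrors those rules locally. `trace_target` and the `/otlp/traces` path are hypothetical, and the sketch assumes that the base URL has no trailing slash, since this page doesn't say how one is handled.

```bash
# Hypothetical helper.
# Usage: trace_target STATE TRACES_ENABLED ENDPOINT_URL [TRACES_ENDPOINT_URL]
# Prints the URL that traces go to, or returns 1 if nothing is delivered.
trace_target() {
  local state="$1" traces_enabled="$2" endpoint_url="$3" traces_url="${4:-}"

  # A disabled destination, or one with traces turned off, receives no spans.
  if [ "$state" != enabled ] || [ "$traces_enabled" != true ]; then
    return 1
  fi

  if [ -n "$traces_url" ]; then
    # traces.endpoint_url is used exactly as registered.
    printf '%s\n' "$traces_url"
  else
    # Assumption: endpoint_url has no trailing slash.
    printf '%s/v1/traces\n' "$endpoint_url"
  fi
}

trace_target enabled true https://gateway.example.com
# prints https://gateway.example.com/v1/traces
trace_target enabled true https://gateway.example.com https://gateway.example.com/otlp/traces
# prints https://gateway.example.com/otlp/traces
```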

#### Example

```bash
curl https://api.anthropic.com/v1/organizations/telemetry_destinations \
    -H 'Content-Type: application/json' \
    -H 'anthropic-version: 2026-10-21' \
    -H "Authorization: Bearer $ANTHROPIC_API_KEY" \
    -d '{
          "endpoint_url": "https://gateway.example.com",
          "workspaces": {
            "type": "all"
          }
        }'
```

##### Response (200)

```json
{
  "id": "id",
  "created_at": "2019-12-27T18:11:19.117Z",
  "delivery_health": {
    "traces": {
      "last_error": "last_error",
      "last_error_at": "2019-12-27T18:11:19.117Z",
      "last_success_at": "2019-12-27T18:11:19.117Z"
    }
  },
  "display_name": "display_name",
  "endpoint_url": "endpoint_url",
  "header_names": [
    "string"
  ],
  "state": {
    "type": "enabled"
  },
  "traces": {
    "content_mode": "metadata_only",
    "enabled": true,
    "endpoint_url": "endpoint_url",
    "max_content_bytes": 0
  },
  "type": "telemetry_destination",
  "updated_at": "2019-12-27T18:11:19.117Z",
  "workspaces": {
    "type": "all"
  }
}
```
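
A request that sets the optional fields might look like the sketch below. `create_destination`, `COLLECTOR_TOKEN`, `WORKSPACE_ID`, the display name, and the `/otlp/traces` path are hypothetical. The sketch assumes that your organization can choose `content`.

```bash
# Hypothetical wrapper. Reads ANTHROPIC_API_KEY, COLLECTOR_TOKEN, and WORKSPACE_ID.
# Assumption: the variables contain no characters that need JSON escaping.
create_destination() {
  curl --silent --show-error \
    https://api.anthropic.com/v1/organizations/telemetry_destinations \
    -H 'Content-Type: application/json' \
    -H 'anthropic-version: 2026-10-21' \
    -H "Authorization: Bearer $ANTHROPIC_API_KEY" \
    --data @- <<EOF
{
  "display_name": "Example collector",
  "endpoint_url": "https://gateway.example.com",
  "headers": {"authorization": "Bearer $COLLECTOR_TOKEN"},
  "traces": {
    "content_mode": "content",
    "endpoint_url": "https://gateway.example.com/otlp/traces"
  },
  "workspaces": {"type": "include", "workspace_ids": ["$WORKSPACE_ID"]}
}
EOF
}
```

Set the three variables, then run `create_destination`. The body goes to curl on standard input, which keeps the collector token out of curl's command-line arguments. The response lists the header only by name, in `header_names`.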

#### Example (Claude Platform on AWS)

```bash
curl https://aws-external-anthropic.$AWS_REGION.api.aws/v1/organizations/telemetry_destinations \
    -H 'Content-Type: application/json' \
    -H 'anthropic-version: 2026-10-21' \
    --aws-sigv4 "aws:amz:$AWS_REGION:aws-external-anthropic" \
    --user "$AWS_ACCESS_KEY_ID:$AWS_SECRET_ACCESS_KEY" \
    -H "x-amz-security-token: $AWS_SESSION_TOKEN" \
    -H "anthropic-workspace-id: $ANTHROPIC_AWS_WORKSPACE_ID" \
    -d '{
          "endpoint_url": "https://gateway.example.com",
          "workspaces": {
            "type": "all"
          }
        }'
```

#### Example (Google Cloud, Anthropic managed)

```bash
curl https://claude.googleapis.com/v1/projects/$ANTHROPIC_GOOGLE_CLOUD_PROJECT/locations/global/claudeOrganization/invoke/v1/organizations/telemetry_destinations \
    -H 'Content-Type: application/json' \
    -H 'anthropic-version: 2026-10-21' \
    -H "Authorization: Bearer $(gcloud auth application-default print-access-token)" \
    -d '{
          "endpoint_url": "https://gateway.example.com",
          "workspaces": {
            "type": "all"
          }
        }'
```

### List Telemetry Destinations

**GET** `/v1/organizations/telemetry_destinations`

List the organization's destinations, newest first, optionally only those that cover given workspaces.

See the [OpenTelemetry export guide](https://platform.claude.com/docs/en/manage-claude/opentelemetry/api?sdk=http) to learn more about destinations.

#### Query parameters

- `limit: optional number`

  Number of destinations to return per page, between 1 and 1,000. Defaults to 20.

  format: int32

- `page: optional string`

  Opaque cursor from a previous response's `next_page`. Leave it out to get the first page.

- `"workspace_ids[]": optional array of string`

  Return only the destinations that cover at least one of these workspaces (`wrkspc_...`).

  Send at most 100 IDs, as `workspace_ids[]`. A destination covers a workspace when its `workspaces.type` is `all`, when its `include` list has the workspace, or when its `exclude` list doesn't have it. Both enabled and disabled destinations can match. An ID that doesn't belong to one of the organization's workspaces doesn't match any destination, not even one whose type is `all`.
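
The coverage rule behind the `workspace_ids[]` filter can be sketched as a small function. `covers` and the `wrkspc_a` style IDs are hypothetical, and the sketch assumes that the workspace belongs to the organization and that you already know the IDs on the destination's list.

```bash
# Hypothetical helper. Usage: covers TYPE WORKSPACE_ID [LISTED_ID ...]
# Returns 0 if a destination of this type covers the workspace.
# Assumption: WORKSPACE_ID is one of the organization's workspaces.
covers() {
  local type="$1" workspace="$2" listed=no id
  shift 2

  # Check whether the workspace is on the destination's list.
  for id in "$@"; do
    if [ "$id" = "$workspace" ]; then
      listed=yes
    fi
  done

  case $type in
    all) return 0 ;;
    include) [ "$listed" = yes ] ;;
    exclude) [ "$listed" = no ] ;;
    *) return 2 ;;  # unknown type
  esac
}

covers exclude wrkspc_a wrkspc_b && echo covered  # prints covered
```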

#### Headers

- `"anthropic-version": optional string`

  The version of the Claude API you want to use.

  Read more about versioning and our version history [here](https://platform.claude.com/docs/en/api/versioning?sdk=http).

- `"anthropic-beta": optional array of AnthropicBeta`

  Optional header to specify the beta version(s) you want to use.

  - `string`

  - `"computer-use-2024-10-22"`

  - `"computer-use-2025-01-24"`

  - `"output-128k-2025-02-19"`

  - `"mcp-client-2025-04-04"`

  - `"mcp-client-2025-11-20"`

  - `"dev-full-thinking-2025-05-14"`

  - `"interleaved-thinking-2025-05-14"`

  - `"code-execution-2025-05-22"`

  - `"context-1m-2025-08-07"`

  - `"context-management-2025-06-27"`

  - `"model-context-window-exceeded-2025-08-26"`

  - `"fast-mode-2026-02-01"`

  - `"output-300k-2026-03-24"`

  - `"user-profiles-2026-03-24"`

  - `"user-profiles-2026-08-18"`

  - `"user-profiles-2026-09-04"`

  - `"advisor-tool-2026-03-01"`

  - `"managed-agents-2026-04-01"`

  - `"dreaming-2026-04-21"`

  - `"thinking-token-count-2026-05-13"`

  - `"server-side-fallback-2026-06-01"`

  - `"server-side-fallback-2026-07-01"`

  - `"fallback-credit-2026-06-01"`

  - `"fallback-credit-2026-07-01"`

  - `"agent-memory-2026-07-22"`

  - `"mid-conversation-tool-changes-2026-07-01"`

  - `"compact-2026-01-12"`

  - `"computer-use-2025-11-24"`

  - `"mcp-tunnels-2026-06-22"`

  - `"structured-outputs-2025-11-13"`

  - `"task-budgets-2026-03-13"`

  - `"thinking-display-updates-2026-08-18"`

  - `"mid-conversation-output-config-2026-07-01"`

  - `"thinking-binding-controls-2026-08-01"`

  - `"mid-conversation-system-clear-at-2026-08-21"`

  - `"compact-2026-09-04"`

  - `"inline-tools-2026-09-15"`

  - `"mcp-client-2026-09-15"`

  - `"ce-plugins-2026-09-01"`

  - `"spend-limit-reads-2026-09-26"`

  - `"telemetry-destinations-2026-08-11"`

  - `"webhooks-2026-10-07"`

  - `"admin-user-sign-out-2026-10-08"`

  - `"message-threads-2026-08-12"`

  - `"analytics-usage-cost-2026-08-24"`

  - `"experimental-claude-tag-2026-10-21"`

  - `"admin-ip-allowlist-2026-10-22"`

  - `"ce-claude-code-managed-settings-2026-10-06"`

  - `"ce-connectors-2026-09-16"`

  - `"ce-project-tags-2026-10-09"`

  - `"efs-2026-10-01"`

  - `"google-managed-data-controls-2026-09-01"`

  - `"mcp-client-2026-11-21"`

  - `"platform-efs-attestation-2026-11-05"`

  - `"resumption-2026-10-08"`

  - `"thinking-display-titles-2026-12-01"`

  - `"user-profiles-billing-2026-10-01"`

#### Returns

- `data: array of BetaTelemetryDestination`

  Destinations on this page, newest first.

  - `type: "telemetry_destination"`

  - `id: string`

    The unique ID of the destination (`tdst_...`).

  - `created_at: string`

    Time the destination was created.

    format: date-time

  - `delivery_health: BetaTelemetryDestinationDeliveryHealth`

    The most recent delivery results for this destination.

    - `traces: BetaTelemetryDestinationSignalDeliveryHealth`

      The most recent span delivery results for this destination.

      - `last_error: string or null`

        A message that describes the most recent failed delivery to the destination, or `null` if no delivery has failed yet.

        Examples are `temporary DNS failure`, `TLS failure`, `timeout`, `connection failure`, `invalid address`, `HTTP error (status 503)`, and `redirect (status 301)`. The message is `invalid address` both for a hostname that doesn't exist and for an address that isn't publicly routable. The message never contains the endpoint's response body, a header value, a network address, or TLS details.

        `last_error` and `last_error_at` always change together. A later successful delivery doesn't clear them. If `last_success_at` is later than `last_error_at`, a delivery has succeeded since this failure.

        See the [OpenTelemetry export guide](https://platform.claude.com/docs/en/manage-claude/opentelemetry/api?sdk=http#delivery-errors) to learn the likely cause of each error.

      - `last_error_at: string or null`

        Time of the failure that `last_error` describes, or `null` if no delivery has failed yet. Changes together with `last_error`.

        format: date-time

      - `last_success_at: string or null`

        Time of the most recent successful delivery to the destination, or `null` if no delivery has succeeded yet.

        format: date-time

  - `display_name: string or null`

    Human-readable name for the destination, or `null` if none was set.

  - `endpoint_url: string`

    The base URL of the destination's OTLP/HTTP endpoint, exactly as registered.

    The API appends the per-signal path, such as `/v1/traces`, on delivery, unless `traces.endpoint_url` is set.

  - `header_names: array of string`

    Names of the registered request headers. Header values are write-only and are never returned.

  - `state: BetaTelemetryDestinationState`

    Whether the destination receives deliveries.

    - `BetaTelemetryDestinationStateEnabled object`

      The telemetry destination receives the spans of the workspaces that it covers.

      - `type: "enabled"`

    - `BetaTelemetryDestinationStateDisabled object`

      The API doesn't deliver anything to the telemetry destination.

      Spans produced while it is disabled aren't delivered later.

      - `type: "disabled"`

      - `reason: BetaTelemetryDestinationDisabledReason`

        Whether a caller or the API disabled the destination and, when the API did, why. Read-only.

        - `BetaTelemetryDestinationDisabledReasonCaller object`

          A caller disabled the destination with an update that set `state` to `disabled`.

          - `type: "caller"`

        - `BetaTelemetryDestinationDisabledReasonSustainedFailure object`

          The API disabled the destination because deliveries to it kept failing, with no successful delivery in between, for longer than a threshold. Anthropic configures the threshold, and it is not part of this contract. If the most recent failure was an invalid address, the reason is `invalid_address` instead.

          - `type: "sustained_failure"`

        - `BetaTelemetryDestinationDisabledReasonInvalidAddress object`

          The API disabled the destination because deliveries to it failed for longer than the `sustained_failure` threshold, and the most recent failure was an invalid address.

          An address is invalid when the DNS answer says that the endpoint's hostname doesn't exist or has no address, or when the address that the API would connect to is reserved or isn't publicly routable, for example a loopback, link-local, private-network, or cloud-metadata address. The API doesn't connect to such an address. It retries the delivery a bounded number of times, as it does after a timeout. A DNS lookup that times out or gets a server failure counts as a temporary DNS failure, not an invalid address.

          - `type: "invalid_address"`

        - `BetaTelemetryDestinationDisabledReasonRedirect object`

          The API disabled the destination because the endpoint answered a delivery with a 3xx status. Redirects are never followed, and one such answer disables the destination at once.

          - `type: "redirect"`

  - `traces: BetaTelemetryDestinationTraces`

    The destination's settings for the traces it receives.

    - `content_mode: BetaTelemetryDestinationContentMode`

      What the exported spans contain.

      - `"metadata_only"`

        The spans contain identifiers, timing, status, token counts, and similar metadata. They don't contain prompt text, completion text, or tool inputs and outputs.

      - `"content"`

        The spans contain the same metadata as `metadata_only`, plus message and tool content.

        An organization with a data-handling restriction, such as under HIPAA, can't choose this mode. The API exports only metadata for such an organization, even to a destination whose `content_mode` is already `content`.

    - `enabled: boolean`

      Whether the destination receives traces. A destination whose `enabled` is `false` keeps its other settings.

    - `endpoint_url: string or null`

      The full URL that the API posts traces to, exactly as registered, or `null` if the destination doesn't have one.

      When it is `null`, the API posts traces to the destination's `endpoint_url` with `/v1/traces` appended.

    - `max_content_bytes: number or null`

      The maximum number of bytes of content that one exported span can contain, or `null` if only the API's maximum applies.

      Content means model prompts and responses, and tool inputs and outputs. The API shortens longer content to this size before it delivers the span. A destination whose `content_mode` is `metadata_only` keeps this value, which takes effect once `content_mode` is `content`.

      format: int32

  - `updated_at: string`

    Time of the last change to the destination's configuration or state. Changes to `delivery_health` don't change `updated_at`.

    An update that sets a header value always changes `updated_at`, even when the value is the same as before. An update that changes the workspace list also changes it, but adding or removing a single workspace outside of an update doesn't.

    format: date-time

  - `workspaces: BetaTelemetryDestinationWorkspaces`

    Which of the organization's workspaces the destination covers.

    - `BetaTelemetryDestinationWorkspacesAll object`

      The destination covers every workspace of the organization, including the default workspace, archived workspaces, and workspaces created later. It doesn't have a list.

      - `type: "all"`

    - `BetaTelemetryDestinationWorkspacesInclude object`

      The destination covers the workspaces on its list, and no others.

      - `type: "include"`

    - `BetaTelemetryDestinationWorkspacesExclude object`

      The destination covers every workspace of the organization except the workspaces on its list. A workspace created later is covered until it is added to the list.

      - `type: "exclude"`

- `next_page: string or null`

  Cursor for the next page, or `null` on the last page.

#### Example

```bash
curl https://api.anthropic.com/v1/organizations/telemetry_destinations \
    -H 'anthropic-version: 2026-10-21' \
    -H "Authorization: Bearer $ANTHROPIC_API_KEY"
```

##### Response (200)

```json
{
  "data": [
    {
      "id": "id",
      "created_at": "2019-12-27T18:11:19.117Z",
      "delivery_health": {
        "traces": {
          "last_error": "last_error",
          "last_error_at": "2019-12-27T18:11:19.117Z",
          "last_success_at": "2019-12-27T18:11:19.117Z"
        }
      },
      "display_name": "display_name",
      "endpoint_url": "endpoint_url",
      "header_names": [
        "string"
      ],
      "state": {
        "type": "enabled"
      },
      "traces": {
        "content_mode": "metadata_only",
        "enabled": true,
        "endpoint_url": "endpoint_url",
        "max_content_bytes": 0
      },
      "type": "telemetry_destination",
      "updated_at": "2019-12-27T18:11:19.117Z",
      "workspaces": {
        "type": "all"
      }
    }
  ],
  "next_page": "next_page"
}
```
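
To read every page, pass each response's `next_page` back as `page` until it is `null`. The following is a minimal sketch that needs `jq`. `list_destinations` is a hypothetical name, and the sketch assumes that you resend the same `workspace_ids[]` filter with every page.

```bash
# Hypothetical helper. Usage: list_destinations [WORKSPACE_ID ...]
# Prints one destination per line as compact JSON.
list_destinations() {
  local page='' response id

  # Replace each workspace ID argument with a curl query-parameter option.
  for id in "$@"; do
    set -- "$@" --data-urlencode "workspace_ids[]=$id"
    shift
  done

  while :; do
    # -G sends the --data-urlencode values as the query string.
    # Assumption: the filter is repeated on every page request.
    response=$(curl --silent --show-error --fail -G \
      https://api.anthropic.com/v1/organizations/telemetry_destinations \
      -H 'anthropic-version: 2026-10-21' \
      -H "Authorization: Bearer $ANTHROPIC_API_KEY" \
      --data-urlencode 'limit=100' \
      ${page:+--data-urlencode "page=$page"} \
      "$@") || return 1

    printf '%s\n' "$response" | jq -c '.data[]'

    # next_page is null on the last page, which leaves $page empty.
    page=$(printf '%s\n' "$response" | jq -r '.next_page // empty')
    [ -n "$page" ] || break
  done
}
```

Run `list_destinations` for all destinations, or add up to 100 workspace IDs as arguments to filter them. The cursor is opaque, so the sketch URL-encodes it and never parses it.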

#### Example (Claude Platform on AWS)

```bash
curl https://aws-external-anthropic.$AWS_REGION.api.aws/v1/organizations/telemetry_destinations \
    -H 'anthropic-version: 2026-10-21' \
    --aws-sigv4 "aws:amz:$AWS_REGION:aws-external-anthropic" \
    --user "$AWS_ACCESS_KEY_ID:$AWS_SECRET_ACCESS_KEY" \
    -H "x-amz-security-token: $AWS_SESSION_TOKEN" \
    -H "anthropic-workspace-id: $ANTHROPIC_AWS_WORKSPACE_ID"
```

#### Example (Google Cloud, Anthropic managed)

```bash
curl https://claude.googleapis.com/v1/projects/$ANTHROPIC_GOOGLE_CLOUD_PROJECT/locations/global/claudeOrganization/invoke/v1/organizations/telemetry_destinations \
    -H 'anthropic-version: 2026-10-21' \
    -H "Authorization: Bearer $(gcloud auth application-default print-access-token)"
```

### Retrieve a Telemetry Destination

**GET** `/v1/organizations/telemetry_destinations/{destination_id}`

Read a destination's configuration, state, and most recent delivery results.

See the [OpenTelemetry export guide](https://platform.claude.com/docs/en/manage-claude/opentelemetry/api?sdk=http#delivery-and-health) to learn how the API delivers spans and when it disables a destination.

#### Path parameters

- `destination_id: string`

  ID of the destination (`tdst_...`).
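
One use of this endpoint is a health check that combines `state` with `delivery_health`. The sketch below needs `jq`. `destination_health` and its output labels are hypothetical, and it assumes that both timestamps are in UTC with the same precision, so that comparing them as strings orders them by time.

```bash
# Hypothetical helper. Usage: destination_health DESTINATION_ID
destination_health() {
  curl --silent --show-error --fail \
    "https://api.anthropic.com/v1/organizations/telemetry_destinations/$1" \
    -H 'anthropic-version: 2026-10-21' \
    -H "Authorization: Bearer $ANTHROPIC_API_KEY" |
    jq -r '
      .delivery_health.traces as $t
      | if .state.type == "disabled" then
          "disabled: \(.state.reason.type)"
        elif $t.last_error_at == null and $t.last_success_at == null then
          "no deliveries yet"
        elif $t.last_error_at == null then
          "healthy"
        # Assumption: same-format UTC timestamps sort correctly as strings.
        elif $t.last_success_at != null and $t.last_success_at > $t.last_error_at then
          "recovered after: \($t.last_error)"
        else
          "failing: \($t.last_error)"
        end'
}
```

A successful delivery doesn't clear `last_error`, so the check compares the two timestamps instead of testing `last_error` alone.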

#### Headers

- `"anthropic-version": optional string`

  The version of the Claude API you want to use.

  Read more about versioning and our version history [here](https://platform.claude.com/docs/en/api/versioning?sdk=http).

- `"anthropic-beta": optional array of AnthropicBeta`

  Optional header to specify the beta version(s) you want to use.

  - `string`

  - `"computer-use-2024-10-22"`

  - `"computer-use-2025-01-24"`

  - `"output-128k-2025-02-19"`

  - `"mcp-client-2025-04-04"`

  - `"mcp-client-2025-11-20"`

  - `"dev-full-thinking-2025-05-14"`

  - `"interleaved-thinking-2025-05-14"`

  - `"code-execution-2025-05-22"`

  - `"context-1m-2025-08-07"`

  - `"context-management-2025-06-27"`

  - `"model-context-window-exceeded-2025-08-26"`

  - `"fast-mode-2026-02-01"`

  - `"output-300k-2026-03-24"`

  - `"user-profiles-2026-03-24"`

  - `"user-profiles-2026-08-18"`

  - `"user-profiles-2026-09-04"`

  - `"advisor-tool-2026-03-01"`

  - `"managed-agents-2026-04-01"`

  - `"dreaming-2026-04-21"`

  - `"thinking-token-count-2026-05-13"`

  - `"server-side-fallback-2026-06-01"`

  - `"server-side-fallback-2026-07-01"`

  - `"fallback-credit-2026-06-01"`

  - `"fallback-credit-2026-07-01"`

  - `"agent-memory-2026-07-22"`

  - `"mid-conversation-tool-changes-2026-07-01"`

  - `"compact-2026-01-12"`

  - `"computer-use-2025-11-24"`

  - `"mcp-tunnels-2026-06-22"`

  - `"structured-outputs-2025-11-13"`

  - `"task-budgets-2026-03-13"`

  - `"thinking-display-updates-2026-08-18"`

  - `"mid-conversation-output-config-2026-07-01"`

  - `"thinking-binding-controls-2026-08-01"`

  - `"mid-conversation-system-clear-at-2026-08-21"`

  - `"compact-2026-09-04"`

  - `"inline-tools-2026-09-15"`

  - `"mcp-client-2026-09-15"`

  - `"ce-plugins-2026-09-01"`

  - `"spend-limit-reads-2026-09-26"`

  - `"telemetry-destinations-2026-08-11"`

  - `"webhooks-2026-10-07"`

  - `"admin-user-sign-out-2026-10-08"`

  - `"message-threads-2026-08-12"`

  - `"analytics-usage-cost-2026-08-24"`

  - `"experimental-claude-tag-2026-10-21"`

  - `"admin-ip-allowlist-2026-10-22"`

  - `"ce-claude-code-managed-settings-2026-10-06"`

  - `"ce-connectors-2026-09-16"`

  - `"ce-project-tags-2026-10-09"`

  - `"efs-2026-10-01"`

  - `"google-managed-data-controls-2026-09-01"`

  - `"mcp-client-2026-11-21"`

  - `"platform-efs-attestation-2026-11-05"`

  - `"resumption-2026-10-08"`

  - `"thinking-display-titles-2026-12-01"`

  - `"user-profiles-billing-2026-10-01"`

#### Returns

- `BetaTelemetryDestination object`

  An OpenTelemetry destination: an OTLP/HTTP endpoint, the request headers sent with every delivery to it, what the exported spans contain, and which workspaces it covers. A destination belongs to an organization. A workspace's spans go to every enabled destination that covers it.

  - `type: "telemetry_destination"`

  - `id: string`

    The unique ID of the destination (`tdst_...`).

  - `created_at: string`

    Time the destination was created.

    format: date-time

  - `delivery_health: BetaTelemetryDestinationDeliveryHealth`

    The most recent delivery results for this destination.

    - `traces: BetaTelemetryDestinationSignalDeliveryHealth`

      The most recent span delivery results for this destination.

      - `last_error: string or null`

        A message that describes the most recent failed delivery to the destination, or `null` if no delivery has failed yet.

        Examples are `temporary DNS failure`, `TLS failure`, `timeout`, `connection failure`, `invalid address`, `HTTP error (status 503)`, and `redirect (status 301)`. The message is `invalid address` both for a hostname that doesn't exist and for an address that isn't publicly routable. The message never contains the endpoint's response body, a header value, a network address, or TLS details.

        `last_error` and `last_error_at` always change together. A later successful delivery doesn't clear them. If `last_success_at` is later than `last_error_at`, a delivery has succeeded since this failure.

        See the [OpenTelemetry export guide](https://platform.claude.com/docs/en/manage-claude/opentelemetry/api?sdk=http#delivery-errors) to learn the likely cause of each error.

      - `last_error_at: string or null`

        Time of the failure that `last_error` describes, or `null` if no delivery has failed yet. Changes together with `last_error`.

        format: date-time

      - `last_success_at: string or null`

        Time of the most recent successful delivery to the destination, or `null` if no delivery has succeeded yet.

        format: date-time

  - `display_name: string or null`

    Human-readable name for the destination, or `null` if none was set.

  - `endpoint_url: string`

    The base URL of the destination's OTLP/HTTP endpoint, exactly as registered.

    The API appends the per-signal path, such as `/v1/traces`, on delivery, unless `traces.endpoint_url` is set.

  - `header_names: array of string`

    Names of the registered request headers. Header values are write-only and are never returned.

  - `state: BetaTelemetryDestinationState`

    Whether the destination receives deliveries.

    - `BetaTelemetryDestinationStateEnabled object`

      The telemetry destination receives the spans of the workspaces that it covers.

      - `type: "enabled"`

    - `BetaTelemetryDestinationStateDisabled object`

      The API doesn't deliver anything to the telemetry destination.

      Spans produced while it is disabled aren't delivered later.

      - `type: "disabled"`

      - `reason: BetaTelemetryDestinationDisabledReason`

        Whether a caller or the API disabled the destination and, when the API did, why. Read-only.

        - `BetaTelemetryDestinationDisabledReasonCaller object`

          A caller disabled the destination with an update that set `state` to `disabled`.

          - `type: "caller"`

        - `BetaTelemetryDestinationDisabledReasonSustainedFailure object`

          The API disabled the destination because deliveries to it kept failing, with no successful delivery in between, for longer than a threshold. Anthropic configures the threshold, and it is not part of this contract. If the most recent failure was an invalid address, the reason is `invalid_address` instead.

          - `type: "sustained_failure"`

        - `BetaTelemetryDestinationDisabledReasonInvalidAddress object`

          The API disabled the destination because deliveries to it failed for longer than the `sustained_failure` threshold, and the most recent failure was an invalid address.

          An address is invalid when the DNS answer says that the endpoint's hostname doesn't exist or has no address, or when the address that the API would connect to is reserved or isn't publicly routable, for example a loopback, link-local, private-network, or cloud-metadata address. The API doesn't connect to such an address. It retries the delivery a bounded number of times, as it does after a timeout. A DNS lookup that times out or gets a server failure counts as a temporary DNS failure, not an invalid address.

          - `type: "invalid_address"`

        - `BetaTelemetryDestinationDisabledReasonRedirect object`

          The API disabled the destination because the endpoint answered a delivery with a 3xx status. Redirects are never followed, and one such answer disables the destination at once.

          - `type: "redirect"`

  - `traces: BetaTelemetryDestinationTraces`

    The destination's settings for the traces it receives.

    - `content_mode: BetaTelemetryDestinationContentMode`

      What the exported spans contain.

      - `"metadata_only"`

        The spans contain identifiers, timing, status, token counts, and similar metadata. They don't contain prompt text, completion text, or tool inputs and outputs.

      - `"content"`

        The spans contain the same metadata as `metadata_only`, plus message and tool content.

        An organization with a data-handling restriction, such as under HIPAA, can't choose this mode. The API exports only metadata for such an organization, even to a destination that already has `content`.

    - `enabled: boolean`

      Whether the destination receives traces. A destination whose `enabled` is `false` keeps its other settings.

    - `endpoint_url: string or null`

      The full URL that the API posts traces to, exactly as registered, or `null` if the destination doesn't have one.

      When it is `null`, the API posts traces to the destination's `endpoint_url` with `/v1/traces` appended.

    - `max_content_bytes: number or null`

      The maximum number of bytes of content that one exported span can contain, or `null` if only the API's maximum applies.

      Content means model prompts and responses, and tool inputs and outputs. The API shortens longer content to this size before it delivers the span. A destination whose `content_mode` is `metadata_only` keeps this value, and the limit takes effect once `content_mode` is `content`.

      format: int32

  - `updated_at: string`

    Time of the last change to the destination's configuration or state. Changes to `delivery_health` don't change it.

    An update that sets a header value always changes `updated_at`, even when the value is the same as before. An update request that changes the workspace list also changes it, but adding or removing a single workspace on the list doesn't.

    format: date-time

  - `workspaces: BetaTelemetryDestinationWorkspaces`

    Which of the organization's workspaces the destination covers.

    - `BetaTelemetryDestinationWorkspacesAll object`

      The destination covers every workspace of the organization, including the default workspace, archived workspaces, and workspaces created later. It doesn't have a list.

      - `type: "all"`

    - `BetaTelemetryDestinationWorkspacesInclude object`

      The destination covers the workspaces on its list, and no others.

      - `type: "include"`

    - `BetaTelemetryDestinationWorkspacesExclude object`

      The destination covers every workspace of the organization except the workspaces on its list. A workspace created later is covered until it is added to the list.

      - `type: "exclude"`
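
The three `workspaces` types can be sketched as a membership check. This is a minimal local model, not an API call: the `covers` helper and the `wrkspc_a`-style IDs are hypothetical, and it assumes you already have the destination's workspace list, since the `workspaces` object above carries only `type`.

```bash
# Hypothetical helper: prints "yes" or "no".
# Usage: covers TYPE WORKSPACE_ID [LISTED_ID...]
covers() {
  scope=$1
  workspace=$2
  shift 2

  # Check whether the workspace is on the destination's list.
  listed=no
  for id in "$@"; do
    if [ "$id" = "$workspace" ]; then listed=yes; fi
  done

  case $scope in
    all) echo yes ;;            # no list: every workspace is covered
    include) echo "$listed" ;;  # only the listed workspaces
    exclude)                    # every workspace except the listed ones
      if [ "$listed" = yes ]; then echo no; else echo yes; fi ;;
    *) echo "unknown type: $scope" >&2; return 1 ;;
  esac
}

# The workspace IDs below are placeholders.
covers include wrkspc_a wrkspc_a wrkspc_b    # yes
covers exclude wrkspc_a wrkspc_a wrkspc_b    # no
covers exclude wrkspc_new wrkspc_a wrkspc_b  # yes
```

The last call mirrors the rule for a workspace created later: under `exclude`, it is covered until it is added to the list.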

#### Example

```bash
curl https://api.anthropic.com/v1/organizations/telemetry_destinations/$DESTINATION_ID \
    -H 'anthropic-version: 2026-10-21' \
    -H "Authorization: Bearer $ANTHROPIC_API_KEY"
```

##### Response (200)

```json
{
  "id": "id",
  "created_at": "2019-12-27T18:11:19.117Z",
  "delivery_health": {
    "traces": {
      "last_error": "last_error",
      "last_error_at": "2019-12-27T18:11:19.117Z",
      "last_success_at": "2019-12-27T18:11:19.117Z"
    }
  },
  "display_name": "display_name",
  "endpoint_url": "endpoint_url",
  "header_names": [
    "string"
  ],
  "state": {
    "type": "enabled"
  },
  "traces": {
    "content_mode": "metadata_only",
    "enabled": true,
    "endpoint_url": "endpoint_url",
    "max_content_bytes": 0
  },
  "type": "telemetry_destination",
  "updated_at": "2019-12-27T18:11:19.117Z",
  "workspaces": {
    "type": "all"
  }
}
```
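
The response has two URL fields, so the URL that receives traces depends on both. A minimal sketch of that rule follows. The `traces_url` helper and the `collector.example.com` URLs are hypothetical, an empty second argument stands in for `null`, and it assumes the base URL has no trailing slash.

```bash
# Hypothetical helper: prints the URL that traces are posted to.
# Usage: traces_url ENDPOINT_URL [TRACES_ENDPOINT_URL]
# Assumption: an empty or missing second argument represents JSON null.
traces_url() {
  base=$1
  override=${2:-}
  if [ -n "$override" ]; then
    # traces.endpoint_url is used exactly as registered.
    printf '%s\n' "$override"
  else
    # Assumption: the base URL doesn't end with a slash.
    printf '%s/v1/traces\n' "$base"
  fi
}

traces_url 'https://collector.example.com'
# https://collector.example.com/v1/traces
traces_url 'https://collector.example.com' 'https://collector.example.com/otlp'
# https://collector.example.com/otlp
```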

#### Example (Claude Platform on AWS)

```bash
curl https://aws-external-anthropic.$AWS_REGION.api.aws/v1/organizations/telemetry_destinations/$DESTINATION_ID \
    -H 'anthropic-version: 2026-10-21' \
    --aws-sigv4 "aws:amz:$AWS_REGION:aws-external-anthropic" \
    --user "$AWS_ACCESS_KEY_ID:$AWS_SECRET_ACCESS_KEY" \
    -H "x-amz-security-token: $AWS_SESSION_TOKEN" \
    -H "anthropic-workspace-id: $ANTHROPIC_AWS_WORKSPACE_ID"
```

#### Example (Google Cloud, Anthropic managed)

```bash
curl https://claude.googleapis.com/v1/projects/$ANTHROPIC_GOOGLE_CLOUD_PROJECT/locations/global/claudeOrganization/invoke/v1/organizations/telemetry_destinations/$DESTINATION_ID \
    -H 'anthropic-version: 2026-10-21' \
    -H "Authorization: Bearer $(gcloud auth application-default print-access-token)"
```
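
Whichever host you read the destination from, a disabled destination reports `state.reason`. The sketch below models how the three API-set reasons relate to each other. It is not the API's implementation: `api_disable_reason` is a hypothetical name, and because the failure threshold isn't published, the sketch takes "past the threshold" as a yes/no input.

```bash
# Hypothetical model of the API-set disable reasons.
# Usage: api_disable_reason LAST_ERROR PAST_THRESHOLD
# Assumption: PAST_THRESHOLD is "yes" or "no", supplied by the caller.
api_disable_reason() {
  last_error=$1
  past_threshold=$2

  # One 3xx answer disables the destination at once.
  case $last_error in
    redirect*) echo redirect; return 0 ;;
  esac

  # Other failures disable it only after the threshold has passed.
  if [ "$past_threshold" != yes ]; then
    echo none  # placeholder for "still enabled", not an API value
    return 0
  fi

  # The most recent failure picks between the two remaining reasons.
  case $last_error in
    'invalid address') echo invalid_address ;;
    *) echo sustained_failure ;;
  esac
}

api_disable_reason 'redirect (status 301)' no   # redirect
api_disable_reason 'invalid address' yes        # invalid_address
api_disable_reason 'temporary DNS failure' yes  # sustained_failure
```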

### Update a Telemetry Destination

**POST** `/v1/organizations/telemetry_destinations/{destination_id}`

Change a telemetry destination's settings, its state, or which workspaces it covers.

Send at least one field. Omitted fields keep their stored values, with one exception: changing the endpoint's hostname or port removes the registered headers. Only `display_name`, `traces`, `traces.endpoint_url`, `traces.content_mode`, `traces.max_content_bytes`, and individual `headers` values accept `null`.
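
Omitting a field and sending `null` have different effects. A minimal sketch, assuming a hypothetical `update_destination` wrapper around the same `curl` call as this endpoint's examples:

```bash
# Hypothetical wrapper. Usage: update_destination DESTINATION_ID JSON_BODY
update_destination() {
  # The endpoint needs at least one field; this catches only a literal {}.
  if [ "$2" = '{}' ]; then
    echo 'send at least one field' >&2
    return 1
  fi
  curl "https://api.anthropic.com/v1/organizations/telemetry_destinations/$1" \
      -H 'Content-Type: application/json' \
      -H 'anthropic-version: 2026-10-21' \
      -H "Authorization: Bearer $ANTHROPIC_API_KEY" \
      -d "$2"
}

# null clears the name and removes the content bound.
# state, workspaces, and headers are omitted, so they keep their values.
body='{"display_name": null, "traces": {"max_content_bytes": null}}'

# update_destination "$DESTINATION_ID" "$body"
```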

If another request changes the destination while the update runs, the API returns a 409 `conflict_error`. Read the destination again, then retry the update.
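
One way to handle the conflict is a bounded read-then-update loop. In this sketch, `update_with_retry`, the `enable_body` callback, and the limit of three attempts are assumptions for illustration, not part of the API.

```bash
# Hypothetical helper: prints the HTTP status of the first non-409 update.
# Usage: update_with_retry DESTINATION_ID BUILD_BODY_FUNCTION
update_with_retry() {
  url="https://api.anthropic.com/v1/organizations/telemetry_destinations/$1"
  build_body=$2

  for attempt in 1 2 3; do  # assumption: three attempts
    # Read the destination so the body is built from its current state.
    current=$(curl -s "$url" \
        -H 'anthropic-version: 2026-10-21' \
        -H "Authorization: Bearer $ANTHROPIC_API_KEY") || return 1
    body=$("$build_body" "$current") || return 1

    # Discard the response body and keep only the status code.
    code=$(curl -s -o /dev/null -w '%{http_code}' "$url" \
        -H 'Content-Type: application/json' \
        -H 'anthropic-version: 2026-10-21' \
        -H "Authorization: Bearer $ANTHROPIC_API_KEY" \
        -d "$body") || return 1

    if [ "$code" != 409 ]; then
      echo "$code"
      return 0
    fi
    echo "attempt $attempt: conflict" >&2
  done
  return 1
}

# Hypothetical callback; this one ignores the current state passed to it.
enable_body() { echo '{"state": {"type": "enabled"}}'; }

# update_with_retry "$DESTINATION_ID" enable_body
```

Rebuilding the body on each attempt gives the callback a chance to account for the other request's change instead of overwriting it.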

See the [OpenTelemetry export guide](https://platform.claude.com/docs/en/manage-claude/opentelemetry/api?sdk=http#delivery-and-health) to learn more about changing a destination.

#### Path parameters

- `destination_id: string`

  ID of the destination (`tdst_...`).

#### Headers

- `"anthropic-version": optional string`

  The version of the Claude API you want to use.

  Read more about versioning and our version history [here](https://platform.claude.com/docs/en/api/versioning?sdk=http).

- `"anthropic-beta": optional array of AnthropicBeta`

  Optional header to specify the beta version(s) you want to use.

  - `string`

  - `"computer-use-2024-10-22"`

  - `"computer-use-2025-01-24"`

  - `"output-128k-2025-02-19"`

  - `"mcp-client-2025-04-04"`

  - `"mcp-client-2025-11-20"`

  - `"dev-full-thinking-2025-05-14"`

  - `"interleaved-thinking-2025-05-14"`

  - `"code-execution-2025-05-22"`

  - `"context-1m-2025-08-07"`

  - `"context-management-2025-06-27"`

  - `"model-context-window-exceeded-2025-08-26"`

  - `"fast-mode-2026-02-01"`

  - `"output-300k-2026-03-24"`

  - `"user-profiles-2026-03-24"`

  - `"user-profiles-2026-08-18"`

  - `"user-profiles-2026-09-04"`

  - `"advisor-tool-2026-03-01"`

  - `"managed-agents-2026-04-01"`

  - `"dreaming-2026-04-21"`

  - `"thinking-token-count-2026-05-13"`

  - `"server-side-fallback-2026-06-01"`

  - `"server-side-fallback-2026-07-01"`

  - `"fallback-credit-2026-06-01"`

  - `"fallback-credit-2026-07-01"`

  - `"agent-memory-2026-07-22"`

  - `"mid-conversation-tool-changes-2026-07-01"`

  - `"compact-2026-01-12"`

  - `"computer-use-2025-11-24"`

  - `"mcp-tunnels-2026-06-22"`

  - `"structured-outputs-2025-11-13"`

  - `"task-budgets-2026-03-13"`

  - `"thinking-display-updates-2026-08-18"`

  - `"mid-conversation-output-config-2026-07-01"`

  - `"thinking-binding-controls-2026-08-01"`

  - `"mid-conversation-system-clear-at-2026-08-21"`

  - `"compact-2026-09-04"`

  - `"inline-tools-2026-09-15"`

  - `"mcp-client-2026-09-15"`

  - `"ce-plugins-2026-09-01"`

  - `"spend-limit-reads-2026-09-26"`

  - `"telemetry-destinations-2026-08-11"`

  - `"webhooks-2026-10-07"`

  - `"admin-user-sign-out-2026-10-08"`

  - `"message-threads-2026-08-12"`

  - `"analytics-usage-cost-2026-08-24"`

  - `"experimental-claude-tag-2026-10-21"`

  - `"admin-ip-allowlist-2026-10-22"`

  - `"ce-claude-code-managed-settings-2026-10-06"`

  - `"ce-connectors-2026-09-16"`

  - `"ce-project-tags-2026-10-09"`

  - `"efs-2026-10-01"`

  - `"google-managed-data-controls-2026-09-01"`

  - `"mcp-client-2026-11-21"`

  - `"platform-efs-attestation-2026-11-05"`

  - `"resumption-2026-10-08"`

  - `"thinking-display-titles-2026-12-01"`

  - `"user-profiles-billing-2026-10-01"`

#### Body parameters

- `display_name: optional string or null`

  New human-readable name, 1 to 255 characters. `null` clears it.

- `endpoint_url: optional string`

  The new base URL of the destination's OTLP/HTTP endpoint. The same rules as on create apply.

  A change of hostname or port first removes every registered header, so send the headers for the new endpoint in the same request. When the destination has a `traces.endpoint_url`, such a change must also set `traces.endpoint_url` to a URL with the new hostname and port, or to `null`. A change of the path alone keeps the headers.

  maxLength: 2048

- `headers: optional map[string] or null`

  Headers to set or remove. The API merges them into the destination's headers by name.

  Names compare case-insensitively. A string value sets or replaces that header. A `null` value removes it. Headers that you omit don't change. The field itself can't be `null`.

  A request that sets a header value must also include `endpoint_url`. The current URL is accepted.

  The resulting set must stay within the same limits as on create. When the request sets a value, each stored value that it doesn't set counts as 4,096 bytes toward the 16,384-byte limit, because you can't read its real length. Four such values already reach the limit, so to change one header of a destination that has four or more other headers, send the values of the others again in the same request.

- `state: optional BetaTelemetryDestinationStateParams`

  Whether the destination receives deliveries after the update. The field can't be `null`.

  - `BetaTelemetryDestinationStateEnabledParams object`

    Start deliveries to the telemetry destination again.

    This doesn't reset `delivery_health`.

    - `type: "enabled"`

  - `BetaTelemetryDestinationStateDisabledParams object`

    Stop deliveries to the telemetry destination.

    Spans produced while it is disabled aren't delivered later. A destination that is already disabled keeps its `reason`.

    - `type: "disabled"`

- `traces: optional BetaTelemetryDestinationTracesParams or null`

  The traces settings to change. Omitted settings keep their stored values.

  `null` sets every traces setting to its create default.

  - `content_mode: optional BetaTelemetryDestinationContentMode or null`

    What the exported spans contain. Defaults to `metadata_only` on create.

    On update, `null` sets `metadata_only`.

    - `"metadata_only"`

      The spans contain identifiers, timing, status, token counts, and similar metadata. They don't contain prompt text, completion text, or tool inputs and outputs.

    - `"content"`

      The spans contain the same metadata as `metadata_only`, plus message and tool content.

      An organization with a data-handling restriction, such as under HIPAA, can't choose this mode. The API exports only metadata for such an organization, even to a destination that already has `content`.

  - `enabled: optional boolean`

    Whether the destination receives traces. Defaults to `true` on create. The field can't be `null`.

  - `endpoint_url: optional string or null`

    The full URL of your collector's traces endpoint, for a collector that takes traces on a path other than `/v1/traces`. The API posts traces to it exactly as given and appends nothing.

    The same rules as for the destination's `endpoint_url` apply, except that any path is allowed. It must have the same scheme, host, and port as the destination's `endpoint_url`. At most 2,048 characters.

    On create, `null` is the same as leaving it out. On update, `null` removes it. The API then posts traces to the destination's `endpoint_url` with `/v1/traces` appended. A change of this URL alone keeps the registered headers.

    maxLength: 2048

  - `max_content_bytes: optional number or null`

    The maximum number of bytes of content that one exported span can contain, from 1 up to the API's maximum. `null` sets no bound, so only the API's maximum applies.

    On create, leaving it out is the same as `null`. The error for a value above the maximum states the maximum.

    format: int32

- `workspaces: optional BetaTelemetryDestinationWorkspacesParams`

  The new workspace scope, in the same form as on create. The field can't be `null`.

  The API refuses an update that changes the type or sends `workspace_ids` while the destination's list has more than 750 workspaces.

  - `BetaTelemetryDestinationWorkspacesAllParams object`

    Cover every workspace of the organization. Doesn't take `workspace_ids`.

    An update that sets `all` empties the destination's workspace list.

    - `type: "all"`

  - `BetaTelemetryDestinationWorkspacesIncludeParams object`

    Cover only the workspaces on the list.

    - `type: "include"`

    - `workspace_ids: optional array of string`

      The IDs of the workspaces on the destination's list (`wrkspc_...`). At most 100 per request.

      On create, these workspaces become the destination's list. If you leave `workspace_ids` out, the list starts empty. If the API refuses one of the IDs, it doesn't create the destination.

      On update, `workspace_ids` replaces the whole list. A workspace that stays on the list keeps its entry and its `created_at`. An empty array empties the list.

      If you leave `workspace_ids` out and the type stays the same, the list doesn't change. If you leave it out and the type changes, the new list starts empty. After a change to `include` without `workspace_ids`, the destination doesn't cover any workspace until one is added. After a change to `exclude` without `workspace_ids`, it covers every workspace.

      An ID sent more than once is added once. An archived workspace can't be added to a list. An update can keep an archived workspace that is already on the list.

  - `BetaTelemetryDestinationWorkspacesExcludeParams object`

    Cover every workspace of the organization except the workspaces on the list.

    - `type: "exclude"`

    - `workspace_ids: optional array of string`

      The IDs of the workspaces on the destination's list (`wrkspc_...`). At most 100 per request.

      On create, these workspaces become the destination's list. If you leave `workspace_ids` out, the list starts empty. If the API refuses one of the IDs, it doesn't create the destination.

      On update, `workspace_ids` replaces the whole list. A workspace that stays on the list keeps its entry and its `created_at`. An empty array empties the list.

      If you leave `workspace_ids` out and the type stays the same, the list doesn't change. If you leave it out and the type changes, the new list starts empty. After a change to `include` without `workspace_ids`, the destination doesn't cover any workspace until one is added. After a change to `exclude` without `workspace_ids`, it covers every workspace.

      An ID sent more than once is added once. An archived workspace can't be added to a list. An update can keep an archived workspace that is already on the list.
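
The `workspaces` rules above can be sketched as a function from the old scope and the request to the resulting list. The `list_after_update` helper, the space-separated lists, the `-` marker for an omitted `workspace_ids`, and the IDs are all assumptions. The sketch leaves out the archived-workspace, 100-ID, and 750-workspace checks.

```bash
# Hypothetical model: prints the workspace list after an update.
# Usage: list_after_update OLD_TYPE NEW_TYPE OLD_LIST SENT
# Assumption: lists are space-separated; SENT is "-" if workspace_ids is omitted.
list_after_update() {
  old_type=$1
  new_type=$2
  old_list=$3
  sent=$4
  result=''

  if [ "$new_type" = all ]; then
    result=''  # setting all empties the list
  elif [ "$sent" != - ]; then
    # workspace_ids replaces the list; a repeated ID is added once.
    for id in $sent; do
      case " $result " in
        *" $id "*) ;;
        *) result="${result:+$result }$id" ;;
      esac
    done
  elif [ "$old_type" = "$new_type" ]; then
    result=$old_list  # omitted, same type: the list is unchanged
  fi
  # Omitted with a type change falls through with an empty list.

  printf '%s\n' "$result"
}

list_after_update include include 'wrkspc_a wrkspc_b' -           # wrkspc_a wrkspc_b
list_after_update include include wrkspc_a 'wrkspc_c wrkspc_c'    # wrkspc_c
list_after_update include exclude 'wrkspc_a wrkspc_b' -           # (empty line)
```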

#### Returns

- `BetaTelemetryDestination object`

  An OpenTelemetry destination: an OTLP/HTTP endpoint, the request headers sent with every delivery to it, what the exported spans contain, and which workspaces it covers. A destination belongs to an organization. A workspace's spans go to every enabled destination that covers it.

  - `type: "telemetry_destination"`

  - `id: string`

    The unique ID of the destination (`tdst_...`).

  - `created_at: string`

    Time the destination was created.

    format: date-time

  - `delivery_health: BetaTelemetryDestinationDeliveryHealth`

    The most recent delivery results for this destination.

    - `traces: BetaTelemetryDestinationSignalDeliveryHealth`

      The most recent results of span deliveries to this destination.

      - `last_error: string or null`

        A message that describes the most recent failed delivery to the destination, or `null` if no delivery has failed yet.

        Examples are `temporary DNS failure`, `TLS failure`, `timeout`, `connection failure`, `invalid address`, `HTTP error (status 503)`, and `redirect (status 301)`. The message is `invalid address` both for a hostname that doesn't exist and for an address that isn't publicly routable. It never contains the endpoint's response body, a header value, a network address, or TLS details.

        `last_error` and `last_error_at` always change together. A later successful delivery doesn't clear them. If `last_success_at` is later than `last_error_at`, a delivery has succeeded since this failure.

        See the [OpenTelemetry export guide](https://platform.claude.com/docs/en/manage-claude/opentelemetry/api?sdk=http#delivery-errors) to learn the likely cause of each error.

      - `last_error_at: string or null`

        Time of the failure that `last_error` describes, or `null` if no delivery has failed yet. Changes together with `last_error`.

        format: date-time

      - `last_success_at: string or null`

        Time of the most recent successful delivery to the destination, or `null` if no delivery has succeeded yet.

        format: date-time

  - `display_name: string or null`

    Human-readable name for the destination, or `null` if none is set.

  - `endpoint_url: string`

    The base URL of the destination's OTLP/HTTP endpoint, exactly as registered.

    The API appends the per-signal path, such as `/v1/traces`, on delivery, unless `traces.endpoint_url` is set.

  - `header_names: array of string`

    Names of the registered request headers. Header values are write-only and are never returned.

  - `state: BetaTelemetryDestinationState`

    Whether the destination receives deliveries.

    - `BetaTelemetryDestinationStateEnabled object`

      The telemetry destination receives the spans of the workspaces that it covers.

      - `type: "enabled"`

    - `BetaTelemetryDestinationStateDisabled object`

      The API doesn't deliver anything to the telemetry destination.

      Spans produced while it is disabled aren't delivered later.

      - `type: "disabled"`

      - `reason: BetaTelemetryDestinationDisabledReason`

        Whether a caller or the API disabled the destination and, when the API did, why. Read-only.

        - `BetaTelemetryDestinationDisabledReasonCaller object`

          A caller disabled the destination with an update that set `state` to `disabled`.

          - `type: "caller"`

        - `BetaTelemetryDestinationDisabledReasonSustainedFailure object`

          The API disabled the destination because deliveries to it kept failing, with no successful delivery in between, for longer than a threshold. Anthropic configures the threshold, and it is not part of this contract. When the most recent failure was an invalid address, the reason is `invalid_address` instead.

          - `type: "sustained_failure"`

        - `BetaTelemetryDestinationDisabledReasonInvalidAddress object`

          The API disabled the destination because deliveries to it failed for longer than the `sustained_failure` threshold, and the most recent failure was an invalid address.

          An address is invalid when the DNS answer says that the endpoint's hostname doesn't exist or has no address, or when the address that the API would connect to is reserved or isn't publicly routable, for example a loopback, link-local, private-network, or cloud-metadata address. The API doesn't connect to such an address. It retries the delivery a bounded number of times, as it does after a timeout.

          A DNS lookup that times out or returns a server failure counts as a temporary DNS failure, not an invalid address.

          - `type: "invalid_address"`

        - `BetaTelemetryDestinationDisabledReasonRedirect object`

          The API disabled the destination because the endpoint answered a delivery with a 3xx status. Redirects are never followed, and one such answer disables the destination at once.

          - `type: "redirect"`

  - `traces: BetaTelemetryDestinationTraces`

    The destination's settings for the traces it receives.

    - `content_mode: BetaTelemetryDestinationContentMode`

      What the exported spans contain.

      - `"metadata_only"`

        The spans contain identifiers, timing, status, token counts, and similar metadata. They don't contain prompt text, completion text, or tool inputs and outputs.

      - `"content"`

        The spans contain the same metadata as `metadata_only`, plus message and tool content.

        An organization with a data-handling restriction, such as under HIPAA, can't choose this mode. The API exports only metadata for such an organization, even to a destination that already has `content`.

    - `enabled: boolean`

      Whether the destination receives traces. A destination whose `enabled` is `false` keeps its other settings.

    - `endpoint_url: string or null`

      The full URL that the API posts traces to, exactly as registered, or `null` if the destination doesn't have one.

      When it is `null`, the API posts traces to the destination's `endpoint_url` with `/v1/traces` appended.

    - `max_content_bytes: number or null`

      The maximum number of bytes of content that one exported span can contain, or `null` if only the API's maximum applies.

      Content means model prompts and responses, and tool inputs and outputs. The API shortens longer content to this size before it delivers the span. A destination whose `content_mode` is `metadata_only` keeps this value, and the limit takes effect once `content_mode` is `content`.

      format: int32

  - `updated_at: string`

    Time of the last change to the destination's configuration or state. Changes to `delivery_health` don't change it.

    An update that sets a header value always changes `updated_at`, even when the value is the same as before. An update request that changes the workspace list also changes it, but adding or removing a single workspace on the list doesn't.

    format: date-time

  - `workspaces: BetaTelemetryDestinationWorkspaces`

    Which of the organization's workspaces the destination covers.

    - `BetaTelemetryDestinationWorkspacesAll object`

      The destination covers every workspace of the organization, including the default workspace, archived workspaces, and workspaces created later. It doesn't have a list.

      - `type: "all"`

    - `BetaTelemetryDestinationWorkspacesInclude object`

      The destination covers the workspaces on its list, and no others.

      - `type: "include"`

    - `BetaTelemetryDestinationWorkspacesExclude object`

      The destination covers every workspace of the organization except the workspaces on its list. A workspace created later is covered until it is added to the list.

      - `type: "exclude"`
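
Because a successful delivery doesn't clear `last_error`, a non-null error alone doesn't mean the destination is failing now. A minimal sketch that compares the two `delivery_health.traces` timestamps follows. The `traces_health` helper and its labels are hypothetical, an empty argument stands in for `null`, and it assumes both timestamps are UTC with the same precision, so that string order matches time order.

```bash
# Hypothetical helper. Usage: traces_health LAST_ERROR_AT LAST_SUCCESS_AT
# Assumption: an empty argument represents JSON null.
traces_health() {
  error_at=$1
  success_at=$2

  if [ -z "$error_at" ] && [ -z "$success_at" ]; then
    echo 'no deliveries yet'
  elif [ -z "$error_at" ]; then
    echo 'no failures yet'
  elif [ -z "$success_at" ]; then
    echo 'failing'
  # Assumption: same-format UTC timestamps, compared as strings.
  elif [ "$success_at" \> "$error_at" ]; then
    echo 'recovered'
  else
    echo 'failing'
  fi
}

traces_health '2019-12-27T18:11:19.117Z' '2019-12-27T18:15:00.000Z'  # recovered
traces_health '2019-12-27T18:11:19.117Z' ''                          # failing
```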

#### Example

```bash
curl https://api.anthropic.com/v1/organizations/telemetry_destinations/$DESTINATION_ID \
    -H 'Content-Type: application/json' \
    -H 'anthropic-version: 2026-10-21' \
    -H "Authorization: Bearer $ANTHROPIC_API_KEY" \
    -d '{}'
```

##### Response (200)

```json
{
  "id": "id",
  "created_at": "2019-12-27T18:11:19.117Z",
  "delivery_health": {
    "traces": {
      "last_error": "last_error",
      "last_error_at": "2019-12-27T18:11:19.117Z",
      "last_success_at": "2019-12-27T18:11:19.117Z"
    }
  },
  "display_name": "display_name",
  "endpoint_url": "endpoint_url",
  "header_names": [
    "string"
  ],
  "state": {
    "type": "enabled"
  },
  "traces": {
    "content_mode": "metadata_only",
    "enabled": true,
    "endpoint_url": "endpoint_url",
    "max_content_bytes": 0
  },
  "type": "telemetry_destination",
  "updated_at": "2019-12-27T18:11:19.117Z",
  "workspaces": {
    "type": "all"
  }
}
```
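
Moving a destination to a new hostname or port touches several body parameters at once. This sketch builds one such body. The `move_body` helper, the URL, the `x-collector-token` header name, and its value are hypothetical, and the sketch assumes that no argument needs JSON escaping.

```bash
# Hypothetical helper: prints an update body for a hostname or port change.
# Usage: move_body NEW_ENDPOINT_URL HEADER_NAME HEADER_VALUE
# Assumption: the arguments contain no quotes, backslashes, or control characters.
move_body() {
  # headers: sent again, because the change removes every registered header.
  # traces.endpoint_url: null, so it can't keep pointing at the old host.
  printf '{"endpoint_url": "%s", "headers": {"%s": "%s"}, "traces": {"endpoint_url": null}}\n' \
      "$1" "$2" "$3"
}

move_body 'https://new.example.com' 'x-collector-token' 'placeholder'
```

Pass the result to `curl` with `-d "$(move_body ...)"`. If the new collector takes traces on a custom path, set `traces.endpoint_url` to a URL with the new hostname and port instead of `null`.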

#### Example (Claude Platform on AWS)

```bash
curl https://aws-external-anthropic.$AWS_REGION.api.aws/v1/organizations/telemetry_destinations/$DESTINATION_ID \
    -H 'Content-Type: application/json' \
    -H 'anthropic-version: 2026-10-21' \
    --aws-sigv4 "aws:amz:$AWS_REGION:aws-external-anthropic" \
    --user "$AWS_ACCESS_KEY_ID:$AWS_SECRET_ACCESS_KEY" \
    -H "x-amz-security-token: $AWS_SESSION_TOKEN" \
    -H "anthropic-workspace-id: $ANTHROPIC_AWS_WORKSPACE_ID" \
    -d '{}'
```

#### Example (Google Cloud, Anthropic managed)

```bash
curl https://claude.googleapis.com/v1/projects/$ANTHROPIC_GOOGLE_CLOUD_PROJECT/locations/global/claudeOrganization/invoke/v1/organizations/telemetry_destinations/$DESTINATION_ID \
    -H 'Content-Type: application/json' \
    -H 'anthropic-version: 2026-10-21' \
    -H "Authorization: Bearer $(gcloud auth application-default print-access-token)" \
    -d '{}'
```
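
On any of these hosts, an update that sets a header value is checked against the 16,384-byte limit described under `headers`. The sketch below adds up the header values before you send the request. The `header_budget` helper is hypothetical.

```bash
# Hypothetical helper: prints the total for the values, and "over" when it exceeds the limit.
# Usage: header_budget KEPT_COUNT [SENT_VALUE...]
# KEPT_COUNT is the number of stored values the request doesn't set.
header_budget() {
  total=$(($1 * 4096))  # each kept value counts as 4,096 bytes
  shift

  # Add the byte length of each sent value.
  for value in "$@"; do
    bytes=$(printf '%s' "$value" | wc -c)
    total=$((total + bytes))
  done

  if [ "$total" -gt 16384 ]; then
    echo "$total over"
  else
    echo "$total"
  fi
}

header_budget 3 abc                  # 12291
header_budget 4 abc                  # 16387 over
header_budget 0 abc abc abc abc abc  # 15
```

The last call corresponds to sending all five values again, which replaces the 4,096-byte estimates with real lengths.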

### Delete a Telemetry Destination

**DELETE** `/v1/organizations/telemetry_destinations/{destination_id}`

Delete a destination and its workspace list.

The API stops sending spans to the destination. The spans of the workspaces it covered still go to the other destinations that cover them. A deleted destination can't be read, listed, or restored.

See the [OpenTelemetry export guide](https://platform.claude.com/docs/en/manage-claude/opentelemetry/api?sdk=http#delivery-and-health) to learn more about managing a destination.

#### Path parameters

- `destination_id: string`

  ID of the destination (`tdst_...`).

#### Headers

- `"anthropic-version": optional string`

  The version of the Claude API you want to use.

  Read more about versioning and our version history [here](https://platform.claude.com/docs/en/api/versioning?sdk=http).

- `"anthropic-beta": optional array of AnthropicBeta`

  Optional header to specify the beta version(s) you want to use.

  - `string`

  - `"computer-use-2024-10-22"`

  - `"computer-use-2025-01-24"`

  - `"output-128k-2025-02-19"`

  - `"mcp-client-2025-04-04"`

  - `"mcp-client-2025-11-20"`

  - `"dev-full-thinking-2025-05-14"`

  - `"interleaved-thinking-2025-05-14"`

  - `"code-execution-2025-05-22"`

  - `"context-1m-2025-08-07"`

  - `"context-management-2025-06-27"`

  - `"model-context-window-exceeded-2025-08-26"`

  - `"fast-mode-2026-02-01"`

  - `"output-300k-2026-03-24"`

  - `"user-profiles-2026-03-24"`

  - `"user-profiles-2026-08-18"`

  - `"user-profiles-2026-09-04"`

  - `"advisor-tool-2026-03-01"`

  - `"managed-agents-2026-04-01"`

  - `"dreaming-2026-04-21"`

  - `"thinking-token-count-2026-05-13"`

  - `"server-side-fallback-2026-06-01"`

  - `"server-side-fallback-2026-07-01"`

  - `"fallback-credit-2026-06-01"`

  - `"fallback-credit-2026-07-01"`

  - `"agent-memory-2026-07-22"`

  - `"mid-conversation-tool-changes-2026-07-01"`

  - `"compact-2026-01-12"`

  - `"computer-use-2025-11-24"`

  - `"mcp-tunnels-2026-06-22"`

  - `"structured-outputs-2025-11-13"`

  - `"task-budgets-2026-03-13"`

  - `"thinking-display-updates-2026-08-18"`

  - `"mid-conversation-output-config-2026-07-01"`

  - `"thinking-binding-controls-2026-08-01"`

  - `"mid-conversation-system-clear-at-2026-08-21"`

  - `"compact-2026-09-04"`

  - `"inline-tools-2026-09-15"`

  - `"mcp-client-2026-09-15"`

  - `"ce-plugins-2026-09-01"`

  - `"spend-limit-reads-2026-09-26"`

  - `"telemetry-destinations-2026-08-11"`

  - `"webhooks-2026-10-07"`

  - `"admin-user-sign-out-2026-10-08"`

  - `"message-threads-2026-08-12"`

  - `"analytics-usage-cost-2026-08-24"`

  - `"experimental-claude-tag-2026-10-21"`

  - `"admin-ip-allowlist-2026-10-22"`

  - `"ce-claude-code-managed-settings-2026-10-06"`

  - `"ce-connectors-2026-09-16"`

  - `"ce-project-tags-2026-10-09"`

  - `"efs-2026-10-01"`

  - `"google-managed-data-controls-2026-09-01"`

  - `"mcp-client-2026-11-21"`

  - `"platform-efs-attestation-2026-11-05"`

  - `"resumption-2026-10-08"`

  - `"thinking-display-titles-2026-12-01"`

  - `"user-profiles-billing-2026-10-01"`

#### Returns

- `BetaDeletedTelemetryDestination object`

  Confirmation that a destination was deleted.

  - `type: "telemetry_destination_deleted"`

  - `telemetry_destination_id: string`

    ID of the deleted destination (`tdst_...`).

#### Example

```bash
curl https://api.anthropic.com/v1/organizations/telemetry_destinations/$DESTINATION_ID \
    -X DELETE \
    -H 'anthropic-version: 2026-10-21' \
    -H "Authorization: Bearer $ANTHROPIC_API_KEY"
```

##### Response (200)

```json
{
  "telemetry_destination_id": "telemetry_destination_id",
  "type": "telemetry_destination_deleted"
}
```

#### Example (Claude Platform on AWS)

```bash
curl https://aws-external-anthropic.$AWS_REGION.api.aws/v1/organizations/telemetry_destinations/$DESTINATION_ID \
    -X DELETE \
    -H 'anthropic-version: 2026-10-21' \
    --aws-sigv4 "aws:amz:$AWS_REGION:aws-external-anthropic" \
    --user "$AWS_ACCESS_KEY_ID:$AWS_SECRET_ACCESS_KEY" \
    -H "x-amz-security-token: $AWS_SESSION_TOKEN" \
    -H "anthropic-workspace-id: $ANTHROPIC_AWS_WORKSPACE_ID"
```

#### Example (Google Cloud, Anthropic managed)

```bash
curl https://claude.googleapis.com/v1/projects/$ANTHROPIC_GOOGLE_CLOUD_PROJECT/locations/global/claudeOrganization/invoke/v1/organizations/telemetry_destinations/$DESTINATION_ID \
    -X DELETE \
    -H 'anthropic-version: 2026-10-21' \
    -H "Authorization: Bearer $(gcloud auth application-default print-access-token)"
```

### Test a Telemetry Destination

**POST** `/v1/organizations/telemetry_destinations/{destination_id}/test`

Send one test span, named `anthropic.test`, to the destination with its registered headers, and report the destination's answer. The span is sent once, without retries.

The response status is 200 whether or not the destination answered with a 2xx status. The `result` field has the type `success`, or the type `failure` with the reason in `error`.

The destination's configuration, `state`, and `delivery_health` don't change. You can also test a disabled destination. Wait 10 seconds between tests of one destination; a request that comes sooner may receive a 429 status.
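
A script that tests the same destination repeatedly can pace itself to respect the 10-second gap. A minimal sketch, assuming the hypothetical helpers `seconds_to_wait` and `test_destination`, and assuming the caller tracks the time of its last test in Unix seconds:

```bash
# Hypothetical helper: seconds left in the 10-second gap, never negative.
# Usage: seconds_to_wait LAST_TEST_EPOCH NOW_EPOCH
seconds_to_wait() {
  remaining=$((10 - ($2 - $1)))
  if [ "$remaining" -lt 0 ]; then remaining=0; fi
  echo "$remaining"
}

# Hypothetical helper: waits out the gap, then sends the test request.
# Usage: test_destination DESTINATION_ID LAST_TEST_EPOCH
test_destination() {
  sleep "$(seconds_to_wait "$2" "$(date +%s)")"
  curl "https://api.anthropic.com/v1/organizations/telemetry_destinations/$1/test" \
      -X POST \
      -H 'Content-Length: 0' \
      -H 'anthropic-version: 2026-10-21' \
      -H "Authorization: Bearer $ANTHROPIC_API_KEY"
}

seconds_to_wait 1000 1004  # 6
seconds_to_wait 1000 1030  # 0
```

This tracks only your own tests, so still be prepared for a 429.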

#### Path parameters

- `destination_id: string`

  ID of the destination to test (starts with `tdst_`).

#### Headers

- `"anthropic-version": optional string`

  The version of the Claude API you want to use.

  Read more about versioning and our version history [here](https://platform.claude.com/docs/en/api/versioning?sdk=http).

- `"anthropic-beta": optional array of AnthropicBeta`

  Optional header to specify the beta version(s) you want to use.

  - `string`

  - `"computer-use-2024-10-22"`

  - `"computer-use-2025-01-24"`

  - `"output-128k-2025-02-19"`

  - `"mcp-client-2025-04-04"`

  - `"mcp-client-2025-11-20"`

  - `"dev-full-thinking-2025-05-14"`

  - `"interleaved-thinking-2025-05-14"`

  - `"code-execution-2025-05-22"`

  - `"context-1m-2025-08-07"`

  - `"context-management-2025-06-27"`

  - `"model-context-window-exceeded-2025-08-26"`

  - `"fast-mode-2026-02-01"`

  - `"output-300k-2026-03-24"`

  - `"user-profiles-2026-03-24"`

  - `"user-profiles-2026-08-18"`

  - `"user-profiles-2026-09-04"`

  - `"advisor-tool-2026-03-01"`

  - `"managed-agents-2026-04-01"`

  - `"dreaming-2026-04-21"`

  - `"thinking-token-count-2026-05-13"`

  - `"server-side-fallback-2026-06-01"`

  - `"server-side-fallback-2026-07-01"`

  - `"fallback-credit-2026-06-01"`

  - `"fallback-credit-2026-07-01"`

  - `"agent-memory-2026-07-22"`

  - `"mid-conversation-tool-changes-2026-07-01"`

  - `"compact-2026-01-12"`

  - `"computer-use-2025-11-24"`

  - `"mcp-tunnels-2026-06-22"`

  - `"structured-outputs-2025-11-13"`

  - `"task-budgets-2026-03-13"`

  - `"thinking-display-updates-2026-08-18"`

  - `"mid-conversation-output-config-2026-07-01"`

  - `"thinking-binding-controls-2026-08-01"`

  - `"mid-conversation-system-clear-at-2026-08-21"`

  - `"compact-2026-09-04"`

  - `"inline-tools-2026-09-15"`

  - `"mcp-client-2026-09-15"`

  - `"ce-plugins-2026-09-01"`

  - `"spend-limit-reads-2026-09-26"`

  - `"telemetry-destinations-2026-08-11"`

  - `"webhooks-2026-10-07"`

  - `"admin-user-sign-out-2026-10-08"`

  - `"message-threads-2026-08-12"`

  - `"analytics-usage-cost-2026-08-24"`

  - `"experimental-claude-tag-2026-10-21"`

  - `"admin-ip-allowlist-2026-10-22"`

  - `"ce-claude-code-managed-settings-2026-10-06"`

  - `"ce-connectors-2026-09-16"`

  - `"ce-project-tags-2026-10-09"`

  - `"efs-2026-10-01"`

  - `"google-managed-data-controls-2026-09-01"`

  - `"mcp-client-2026-11-21"`

  - `"platform-efs-attestation-2026-11-05"`

  - `"resumption-2026-10-08"`

  - `"thinking-display-titles-2026-12-01"`

  - `"user-profiles-billing-2026-10-01"`

#### Returns

- `BetaTelemetryDestinationTestResponse object`

  The result of one test span sent to a destination.

  - `type: "telemetry_destination_test"`

  - `result: BetaTelemetryDestinationTestResult`

    The outcome of the test: `success` when the destination answered with a 2xx status, otherwise `failure` with the reason.

    - `BetaTelemetryDestinationTestSuccess object`

      The destination answered the test span with a 2xx status.

      - `type: "success"`

    - `BetaTelemetryDestinationTestFailure object`

      The test span was not delivered.

      - `type: "failure"`

      - `error: string`

        A message that describes why the test span was not delivered, including the HTTP status code when the destination returned one. Examples: `HTTP error (status 403)`, `timeout`, `TLS failure`. It has the same form as the destination's `delivery_health.last_error` and never contains the destination's response body, any header value, a network address, or TLS details.

#### Example

```bash
curl https://api.anthropic.com/v1/organizations/telemetry_destinations/$DESTINATION_ID/test \
    -X POST \
    -H 'Content-Length: 0' \
    -H 'anthropic-version: 2026-10-21' \
    -H "Authorization: Bearer $ANTHROPIC_API_KEY"
```

##### Response (200)

```json
{
  "result": {
    "type": "success"
  },
  "type": "telemetry_destination_test"
}
```
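
The outcome of the test is in `result.type`, so a script needs to read the body as well as the HTTP status. The following is a minimal sketch, assuming `jq` is installed and that a failed delivery also comes back in a 200 response. The function name `test_destination` and its exit codes are hypothetical.

```bash
# Hypothetical helper: send a test span and report the outcome.
# Assumes jq is installed and ANTHROPIC_API_KEY is set.
test_destination() {
  local destination_id="$1" response

  # --fail makes curl exit non-zero when the API call itself is rejected.
  response=$(curl --silent --show-error --fail \
      "https://api.anthropic.com/v1/organizations/telemetry_destinations/$destination_id/test" \
      -X POST \
      -H 'Content-Length: 0' \
      -H 'anthropic-version: 2026-10-21' \
      -H "Authorization: Bearer $ANTHROPIC_API_KEY") || return 2

  # Assumption: a failed delivery is reported in the body of a 200 response.
  if [ "$(printf '%s\n' "$response" | jq -r '.result.type')" = "success" ]; then
    echo "delivered"
  else
    echo "not delivered: $(printf '%s\n' "$response" | jq -r '.result.error')" >&2
    return 1
  fi
}
```

Call it as `test_destination "$DESTINATION_ID"`. Exit code 1 means the destination did not accept the span, and exit code 2 means the API request failed.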

#### Example (Claude Platform on AWS)

```bash
curl https://aws-external-anthropic.$AWS_REGION.api.aws/v1/organizations/telemetry_destinations/$DESTINATION_ID/test \
    -X POST \
    -H 'anthropic-version: 2026-10-21' \
    --aws-sigv4 "aws:amz:$AWS_REGION:aws-external-anthropic" \
    --user "$AWS_ACCESS_KEY_ID:$AWS_SECRET_ACCESS_KEY" \
    -H "x-amz-security-token: $AWS_SESSION_TOKEN" \
    -H "anthropic-workspace-id: $ANTHROPIC_AWS_WORKSPACE_ID"
```

#### Example (Google Cloud, Anthropic managed)

```bash
curl https://claude.googleapis.com/v1/projects/$ANTHROPIC_GOOGLE_CLOUD_PROJECT/locations/global/claudeOrganization/invoke/v1/organizations/telemetry_destinations/$DESTINATION_ID/test \
    -X POST \
    -H 'Content-Length: 0' \
    -H 'anthropic-version: 2026-10-21' \
    -H "Authorization: Bearer $(gcloud auth application-default print-access-token)"
```

## Organization › Telemetry Destinations › Workspaces

### List Telemetry Destination Workspaces

**GET** `/v1/organizations/telemetry_destinations/{destination_id}/workspaces`

List the workspaces on a destination's workspace list, newest entry first.

The list includes archived workspaces. A destination whose `workspaces.type` is `all` doesn't have a list, so the API returns an empty page.

See the [OpenTelemetry export guide](https://platform.claude.com/docs/en/manage-claude/opentelemetry/api?sdk=http#choose-workspaces-for-a-destination) to learn more about choosing workspaces for a destination.

#### Path parameters

- `destination_id: string`

  ID of the destination (`tdst_...`).

#### Query parameters

- `limit: optional number`

  Number of entries to return per page, between 1 and 1,000. Defaults to 20.

  format: int32

- `page: optional string`

  Opaque cursor from a previous response's `next_page`. Leave it out to get the first page.

#### Headers

- `"anthropic-version": optional string`

  The version of the Claude API you want to use.

  Read more about versioning and our version history [here](https://platform.claude.com/docs/en/api/versioning?sdk=http).

- `"anthropic-beta": optional array of AnthropicBeta`

  Optional header to specify the beta version(s) you want to use.

  - `string`

  - `"computer-use-2024-10-22"`

  - `"computer-use-2025-01-24"`

  - `"output-128k-2025-02-19"`

  - `"mcp-client-2025-04-04"`

  - `"mcp-client-2025-11-20"`

  - `"dev-full-thinking-2025-05-14"`

  - `"interleaved-thinking-2025-05-14"`

  - `"code-execution-2025-05-22"`

  - `"context-1m-2025-08-07"`

  - `"context-management-2025-06-27"`

  - `"model-context-window-exceeded-2025-08-26"`

  - `"fast-mode-2026-02-01"`

  - `"output-300k-2026-03-24"`

  - `"user-profiles-2026-03-24"`

  - `"user-profiles-2026-08-18"`

  - `"user-profiles-2026-09-04"`

  - `"advisor-tool-2026-03-01"`

  - `"managed-agents-2026-04-01"`

  - `"dreaming-2026-04-21"`

  - `"thinking-token-count-2026-05-13"`

  - `"server-side-fallback-2026-06-01"`

  - `"server-side-fallback-2026-07-01"`

  - `"fallback-credit-2026-06-01"`

  - `"fallback-credit-2026-07-01"`

  - `"agent-memory-2026-07-22"`

  - `"mid-conversation-tool-changes-2026-07-01"`

  - `"compact-2026-01-12"`

  - `"computer-use-2025-11-24"`

  - `"mcp-tunnels-2026-06-22"`

  - `"structured-outputs-2025-11-13"`

  - `"task-budgets-2026-03-13"`

  - `"thinking-display-updates-2026-08-18"`

  - `"mid-conversation-output-config-2026-07-01"`

  - `"thinking-binding-controls-2026-08-01"`

  - `"mid-conversation-system-clear-at-2026-08-21"`

  - `"compact-2026-09-04"`

  - `"inline-tools-2026-09-15"`

  - `"mcp-client-2026-09-15"`

  - `"ce-plugins-2026-09-01"`

  - `"spend-limit-reads-2026-09-26"`

  - `"telemetry-destinations-2026-08-11"`

  - `"webhooks-2026-10-07"`

  - `"admin-user-sign-out-2026-10-08"`

  - `"message-threads-2026-08-12"`

  - `"analytics-usage-cost-2026-08-24"`

  - `"experimental-claude-tag-2026-10-21"`

  - `"admin-ip-allowlist-2026-10-22"`

  - `"ce-claude-code-managed-settings-2026-10-06"`

  - `"ce-connectors-2026-09-16"`

  - `"ce-project-tags-2026-10-09"`

  - `"efs-2026-10-01"`

  - `"google-managed-data-controls-2026-09-01"`

  - `"mcp-client-2026-11-21"`

  - `"platform-efs-attestation-2026-11-05"`

  - `"resumption-2026-10-08"`

  - `"thinking-display-titles-2026-12-01"`

  - `"user-profiles-billing-2026-10-01"`

#### Returns

- `data: array of BetaTelemetryDestinationWorkspace`

  Entries on this page, newest first.

  - `type: "telemetry_destination_workspace"`

  - `created_at: string`

    Time the workspace was added to the list.

    format: date-time

  - `telemetry_destination_id: string`

    ID of the telemetry destination (`tdst_...`).

  - `workspace_id: string`

    ID of the workspace (`wrkspc_...`).

- `next_page: string or null`

  Cursor for the next page. `null` on the last page.

#### Example

```bash
curl https://api.anthropic.com/v1/organizations/telemetry_destinations/$DESTINATION_ID/workspaces \
    -H 'anthropic-version: 2026-10-21' \
    -H "Authorization: Bearer $ANTHROPIC_API_KEY"
```

##### Response (200)

```json
{
  "data": [
    {
      "created_at": "2019-12-27T18:11:19.117Z",
      "telemetry_destination_id": "telemetry_destination_id",
      "type": "telemetry_destination_workspace",
      "workspace_id": "workspace_id"
    }
  ],
  "next_page": "next_page"
}
```
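
To read the whole list, pass each response's `next_page` back as `page` until it is `null`. The following is a minimal sketch of that loop, assuming `jq` is installed. The function name `list_destination_workspaces` and the page size of 100 are illustrative choices.

```bash
# Hypothetical helper: print every workspace ID on a destination's list.
# Assumes jq is installed and ANTHROPIC_API_KEY is set.
list_destination_workspaces() {
  local destination_id="$1" page="" response
  local url="https://api.anthropic.com/v1/organizations/telemetry_destinations/$destination_id/workspaces"

  while :; do
    # --get sends the encoded pairs as query parameters.
    # The page parameter is left out on the first request.
    response=$(curl --silent --show-error --fail --get "$url" \
        --data-urlencode 'limit=100' \
        ${page:+--data-urlencode "page=$page"} \
        -H 'anthropic-version: 2026-10-21' \
        -H "Authorization: Bearer $ANTHROPIC_API_KEY") || return 1

    printf '%s\n' "$response" | jq -r '.data[].workspace_id'

    # A null next_page becomes an empty string, which ends the loop.
    page=$(printf '%s\n' "$response" | jq -r '.next_page // empty')
    [ -n "$page" ] || break
  done
}
```

The cursor is opaque, so the sketch URL-encodes it and passes it back unchanged.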

#### Example (Claude Platform on AWS)

```bash
curl https://aws-external-anthropic.$AWS_REGION.api.aws/v1/organizations/telemetry_destinations/$DESTINATION_ID/workspaces \
    -H 'anthropic-version: 2026-10-21' \
    --aws-sigv4 "aws:amz:$AWS_REGION:aws-external-anthropic" \
    --user "$AWS_ACCESS_KEY_ID:$AWS_SECRET_ACCESS_KEY" \
    -H "x-amz-security-token: $AWS_SESSION_TOKEN" \
    -H "anthropic-workspace-id: $ANTHROPIC_AWS_WORKSPACE_ID"
```

#### Example (Google Cloud, Anthropic managed)

```bash
curl https://claude.googleapis.com/v1/projects/$ANTHROPIC_GOOGLE_CLOUD_PROJECT/locations/global/claudeOrganization/invoke/v1/organizations/telemetry_destinations/$DESTINATION_ID/workspaces \
    -H 'anthropic-version: 2026-10-21' \
    -H "Authorization: Bearer $(gcloud auth application-default print-access-token)"
```

### Add a Telemetry Destination Workspace

**POST** `/v1/organizations/telemetry_destinations/{destination_id}/workspaces/{workspace_id}`

Add one workspace to a destination's workspace list.

Under `include`, the workspace's spans start going to the destination. Under `exclude`, they stop. A list holds at most 1,000 workspaces.

Adding a workspace that is already on the list changes nothing and returns the existing entry. An archived workspace can't be added unless it is already on the list. A destination whose `workspaces.type` is `all` doesn't have a list, so the API returns 400. To change which workspaces such a destination covers, update its `workspaces` field.

See the [OpenTelemetry export guide](https://platform.claude.com/docs/en/manage-claude/opentelemetry/api?sdk=http#choose-workspaces-for-a-destination) to learn more about choosing workspaces for a destination.

#### Path parameters

- `destination_id: string`

  ID of the destination (`tdst_...`).

- `workspace_id: string`

  ID of the workspace to add (`wrkspc_...`).

#### Headers

- `"anthropic-version": optional string`

  The version of the Claude API you want to use.

  Read more about versioning and our version history [here](https://platform.claude.com/docs/en/api/versioning?sdk=http).

- `"anthropic-beta": optional array of AnthropicBeta`

  Optional header to specify the beta version(s) you want to use.

  - `string`

  - `"computer-use-2024-10-22"`

  - `"computer-use-2025-01-24"`

  - `"output-128k-2025-02-19"`

  - `"mcp-client-2025-04-04"`

  - `"mcp-client-2025-11-20"`

  - `"dev-full-thinking-2025-05-14"`

  - `"interleaved-thinking-2025-05-14"`

  - `"code-execution-2025-05-22"`

  - `"context-1m-2025-08-07"`

  - `"context-management-2025-06-27"`

  - `"model-context-window-exceeded-2025-08-26"`

  - `"fast-mode-2026-02-01"`

  - `"output-300k-2026-03-24"`

  - `"user-profiles-2026-03-24"`

  - `"user-profiles-2026-08-18"`

  - `"user-profiles-2026-09-04"`

  - `"advisor-tool-2026-03-01"`

  - `"managed-agents-2026-04-01"`

  - `"dreaming-2026-04-21"`

  - `"thinking-token-count-2026-05-13"`

  - `"server-side-fallback-2026-06-01"`

  - `"server-side-fallback-2026-07-01"`

  - `"fallback-credit-2026-06-01"`

  - `"fallback-credit-2026-07-01"`

  - `"agent-memory-2026-07-22"`

  - `"mid-conversation-tool-changes-2026-07-01"`

  - `"compact-2026-01-12"`

  - `"computer-use-2025-11-24"`

  - `"mcp-tunnels-2026-06-22"`

  - `"structured-outputs-2025-11-13"`

  - `"task-budgets-2026-03-13"`

  - `"thinking-display-updates-2026-08-18"`

  - `"mid-conversation-output-config-2026-07-01"`

  - `"thinking-binding-controls-2026-08-01"`

  - `"mid-conversation-system-clear-at-2026-08-21"`

  - `"compact-2026-09-04"`

  - `"inline-tools-2026-09-15"`

  - `"mcp-client-2026-09-15"`

  - `"ce-plugins-2026-09-01"`

  - `"spend-limit-reads-2026-09-26"`

  - `"telemetry-destinations-2026-08-11"`

  - `"webhooks-2026-10-07"`

  - `"admin-user-sign-out-2026-10-08"`

  - `"message-threads-2026-08-12"`

  - `"analytics-usage-cost-2026-08-24"`

  - `"experimental-claude-tag-2026-10-21"`

  - `"admin-ip-allowlist-2026-10-22"`

  - `"ce-claude-code-managed-settings-2026-10-06"`

  - `"ce-connectors-2026-09-16"`

  - `"ce-project-tags-2026-10-09"`

  - `"efs-2026-10-01"`

  - `"google-managed-data-controls-2026-09-01"`

  - `"mcp-client-2026-11-21"`

  - `"platform-efs-attestation-2026-11-05"`

  - `"resumption-2026-10-08"`

  - `"thinking-display-titles-2026-12-01"`

  - `"user-profiles-billing-2026-10-01"`

#### Returns

- `BetaTelemetryDestinationWorkspace object`

  A workspace on a telemetry destination's workspace list.

  Under `include`, the destination covers the workspace. Under `exclude`, the destination skips the workspace and covers every workspace that isn't on the list. The entry doesn't have an `id`. Its `telemetry_destination_id` and `workspace_id` together identify it.

  - `type: "telemetry_destination_workspace"`

  - `created_at: string`

    Time the workspace was added to the list.

    format: date-time

  - `telemetry_destination_id: string`

    ID of the telemetry destination (`tdst_...`).

  - `workspace_id: string`

    ID of the workspace (`wrkspc_...`).
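
The same entry has opposite effects under `include` and `exclude`. The following local sketch models that rule without calling the API. It assumes `all`, `include`, and `exclude` are the values of `workspaces.type` and that `all` covers every workspace. The function name `destination_covers` and the workspace IDs are hypothetical.

```bash
# Hypothetical helper: succeed if the destination covers the workspace.
# Usage: destination_covers TYPE WORKSPACE_ID [LISTED_WORKSPACE_ID...]
destination_covers() {
  local type="$1" workspace_id="$2" entry listed=false
  shift 2

  # Check whether the workspace is on the destination's list.
  for entry in "$@"; do
    if [ "$entry" = "$workspace_id" ]; then
      listed=true
    fi
  done

  # Assumption: these are the only values of workspaces.type.
  case "$type" in
    all) return 0 ;;
    include) [ "$listed" = true ] ;;
    exclude) [ "$listed" = false ] ;;
    *) echo "unknown type: $type" >&2; return 2 ;;
  esac
}

destination_covers include wrkspc_a wrkspc_a wrkspc_b && echo "covered"  # prints "covered"
destination_covers exclude wrkspc_a wrkspc_a wrkspc_b || echo "skipped"  # prints "skipped"
```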

#### Example

```bash
curl https://api.anthropic.com/v1/organizations/telemetry_destinations/$DESTINATION_ID/workspaces/$WORKSPACE_ID \
    -X POST \
    -H 'Content-Length: 0' \
    -H 'anthropic-version: 2026-10-21' \
    -H "Authorization: Bearer $ANTHROPIC_API_KEY"
```

##### Response (200)

```json
{
  "created_at": "2019-12-27T18:11:19.117Z",
  "telemetry_destination_id": "telemetry_destination_id",
  "type": "telemetry_destination_workspace",
  "workspace_id": "workspace_id"
}
```
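
Each request adds one workspace, and adding a listed workspace again changes nothing, so a loop over several IDs can be rerun after a partial failure. The following is a minimal sketch that treats any status other than 200 as a failure. The function name `add_destination_workspaces` is hypothetical.

```bash
# Hypothetical helper: add several workspaces, one request each.
# Usage: add_destination_workspaces DESTINATION_ID WORKSPACE_ID...
# Assumes ANTHROPIC_API_KEY is set.
add_destination_workspaces() {
  local destination_id="$1" workspace_id code failed=0
  shift

  for workspace_id in "$@"; do
    # Discard the body and keep only the HTTP status code.
    code=$(curl --silent --output /dev/null --write-out '%{http_code}' \
        "https://api.anthropic.com/v1/organizations/telemetry_destinations/$destination_id/workspaces/$workspace_id" \
        -X POST \
        -H 'Content-Length: 0' \
        -H 'anthropic-version: 2026-10-21' \
        -H "Authorization: Bearer $ANTHROPIC_API_KEY") || true

    if [ "$code" = "200" ]; then
      echo "$workspace_id: on the list"
    else
      # Continue with the remaining IDs, but remember the failure.
      echo "$workspace_id: failed with HTTP $code" >&2
      failed=1
    fi
  done

  return "$failed"
}
```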

#### Example (Claude Platform on AWS)

```bash
curl https://aws-external-anthropic.$AWS_REGION.api.aws/v1/organizations/telemetry_destinations/$DESTINATION_ID/workspaces/$WORKSPACE_ID \
    -X POST \
    -H 'anthropic-version: 2026-10-21' \
    --aws-sigv4 "aws:amz:$AWS_REGION:aws-external-anthropic" \
    --user "$AWS_ACCESS_KEY_ID:$AWS_SECRET_ACCESS_KEY" \
    -H "x-amz-security-token: $AWS_SESSION_TOKEN" \
    -H "anthropic-workspace-id: $ANTHROPIC_AWS_WORKSPACE_ID"
```

#### Example (Google Cloud, Anthropic managed)

```bash
curl https://claude.googleapis.com/v1/projects/$ANTHROPIC_GOOGLE_CLOUD_PROJECT/locations/global/claudeOrganization/invoke/v1/organizations/telemetry_destinations/$DESTINATION_ID/workspaces/$WORKSPACE_ID \
    -X POST \
    -H 'Content-Length: 0' \
    -H 'anthropic-version: 2026-10-21' \
    -H "Authorization: Bearer $(gcloud auth application-default print-access-token)"
```

### Remove a Telemetry Destination Workspace

**DELETE** `/v1/organizations/telemetry_destinations/{destination_id}/workspaces/{workspace_id}`

Remove one workspace from a destination's workspace list.

Under `include`, the workspace's spans stop going to the destination. Under `exclude`, they start. Archived workspaces can also be removed.

The API returns 404 when the workspace isn't on the list. A destination whose `workspaces.type` is `all` doesn't have a list, so the API returns 400.

See the [OpenTelemetry export guide](https://platform.claude.com/docs/en/manage-claude/opentelemetry/api?sdk=http#choose-workspaces-for-a-destination) to learn more about choosing workspaces for a destination.

#### Path parameters

- `destination_id: string`

  ID of the destination (`tdst_...`).

- `workspace_id: string`

  ID of the workspace to remove (`wrkspc_...`).

#### Headers

- `"anthropic-version": optional string`

  The version of the Claude API you want to use.

  Read more about versioning and our version history [here](https://platform.claude.com/docs/en/api/versioning?sdk=http).

- `"anthropic-beta": optional array of AnthropicBeta`

  Optional header to specify the beta version(s) you want to use.

  - `string`

  - `"computer-use-2024-10-22"`

  - `"computer-use-2025-01-24"`

  - `"output-128k-2025-02-19"`

  - `"mcp-client-2025-04-04"`

  - `"mcp-client-2025-11-20"`

  - `"dev-full-thinking-2025-05-14"`

  - `"interleaved-thinking-2025-05-14"`

  - `"code-execution-2025-05-22"`

  - `"context-1m-2025-08-07"`

  - `"context-management-2025-06-27"`

  - `"model-context-window-exceeded-2025-08-26"`

  - `"fast-mode-2026-02-01"`

  - `"output-300k-2026-03-24"`

  - `"user-profiles-2026-03-24"`

  - `"user-profiles-2026-08-18"`

  - `"user-profiles-2026-09-04"`

  - `"advisor-tool-2026-03-01"`

  - `"managed-agents-2026-04-01"`

  - `"dreaming-2026-04-21"`

  - `"thinking-token-count-2026-05-13"`

  - `"server-side-fallback-2026-06-01"`

  - `"server-side-fallback-2026-07-01"`

  - `"fallback-credit-2026-06-01"`

  - `"fallback-credit-2026-07-01"`

  - `"agent-memory-2026-07-22"`

  - `"mid-conversation-tool-changes-2026-07-01"`

  - `"compact-2026-01-12"`

  - `"computer-use-2025-11-24"`

  - `"mcp-tunnels-2026-06-22"`

  - `"structured-outputs-2025-11-13"`

  - `"task-budgets-2026-03-13"`

  - `"thinking-display-updates-2026-08-18"`

  - `"mid-conversation-output-config-2026-07-01"`

  - `"thinking-binding-controls-2026-08-01"`

  - `"mid-conversation-system-clear-at-2026-08-21"`

  - `"compact-2026-09-04"`

  - `"inline-tools-2026-09-15"`

  - `"mcp-client-2026-09-15"`

  - `"ce-plugins-2026-09-01"`

  - `"spend-limit-reads-2026-09-26"`

  - `"telemetry-destinations-2026-08-11"`

  - `"webhooks-2026-10-07"`

  - `"admin-user-sign-out-2026-10-08"`

  - `"message-threads-2026-08-12"`

  - `"analytics-usage-cost-2026-08-24"`

  - `"experimental-claude-tag-2026-10-21"`

  - `"admin-ip-allowlist-2026-10-22"`

  - `"ce-claude-code-managed-settings-2026-10-06"`

  - `"ce-connectors-2026-09-16"`

  - `"ce-project-tags-2026-10-09"`

  - `"efs-2026-10-01"`

  - `"google-managed-data-controls-2026-09-01"`

  - `"mcp-client-2026-11-21"`

  - `"platform-efs-attestation-2026-11-05"`

  - `"resumption-2026-10-08"`

  - `"thinking-display-titles-2026-12-01"`

  - `"user-profiles-billing-2026-10-01"`

#### Returns

- `BetaDeletedTelemetryDestinationWorkspace object`

  Confirmation that a workspace was removed from a destination's list.

  - `type: "telemetry_destination_workspace_deleted"`

  - `telemetry_destination_id: string`

    ID of the telemetry destination (`tdst_...`).

  - `workspace_id: string`

    ID of the workspace that was removed (`wrkspc_...`).

#### Example

```bash
curl https://api.anthropic.com/v1/organizations/telemetry_destinations/$DESTINATION_ID/workspaces/$WORKSPACE_ID \
    -X DELETE \
    -H 'anthropic-version: 2026-10-21' \
    -H "Authorization: Bearer $ANTHROPIC_API_KEY"
```

##### Response (200)

```json
{
  "telemetry_destination_id": "telemetry_destination_id",
  "type": "telemetry_destination_workspace_deleted",
  "workspace_id": "workspace_id"
}
```
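
Removing the same workspace twice returns 404 the second time. A script that only needs the workspace off the list can treat that status as success. The following is a minimal sketch, assuming the destination ID is valid so that a 404 refers to the workspace. The function name `ensure_workspace_removed` is hypothetical.

```bash
# Hypothetical helper: make sure a workspace is not on a destination's list.
# Assumes ANTHROPIC_API_KEY is set.
ensure_workspace_removed() {
  local destination_id="$1" workspace_id="$2" code

  # Discard the body and keep only the HTTP status code.
  code=$(curl --silent --output /dev/null --write-out '%{http_code}' \
      "https://api.anthropic.com/v1/organizations/telemetry_destinations/$destination_id/workspaces/$workspace_id" \
      -X DELETE \
      -H 'anthropic-version: 2026-10-21' \
      -H "Authorization: Bearer $ANTHROPIC_API_KEY") || true

  case "$code" in
    200) echo "removed" ;;
    # Assumption: the destination exists, so 404 means "not on the list".
    404) echo "not on the list" ;;
    # Includes the 400 returned when workspaces.type is all.
    *) echo "failed with HTTP $code" >&2; return 1 ;;
  esac
}
```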

#### Example (Claude Platform on AWS)

```bash
curl https://aws-external-anthropic.$AWS_REGION.api.aws/v1/organizations/telemetry_destinations/$DESTINATION_ID/workspaces/$WORKSPACE_ID \
    -X DELETE \
    -H 'anthropic-version: 2026-10-21' \
    --aws-sigv4 "aws:amz:$AWS_REGION:aws-external-anthropic" \
    --user "$AWS_ACCESS_KEY_ID:$AWS_SECRET_ACCESS_KEY" \
    -H "x-amz-security-token: $AWS_SESSION_TOKEN" \
    -H "anthropic-workspace-id: $ANTHROPIC_AWS_WORKSPACE_ID"
```

#### Example (Google Cloud, Anthropic managed)

```bash
curl https://claude.googleapis.com/v1/projects/$ANTHROPIC_GOOGLE_CLOUD_PROJECT/locations/global/claudeOrganization/invoke/v1/organizations/telemetry_destinations/$DESTINATION_ID/workspaces/$WORKSPACE_ID \
    -X DELETE \
    -H 'anthropic-version: 2026-10-21' \
    -H "Authorization: Bearer $(gcloud auth application-default print-access-token)"
```

## Organization › Webhooks

### Create Organization Webhook Endpoint

**POST** `/v1/organizations/webhooks`

Create an organization webhook endpoint.

An organization webhook endpoint belongs to the organization rather than to one of its workspaces. An organization can have at most 32 organization webhook endpoints, counting both enabled and disabled ones.

The response includes the endpoint's signing secret. No read operation returns it, so store it when you receive it.

Every request must include the beta header `anthropic-beta: webhooks-2026-10-07`. A request without it returns `404`, exactly as if this API did not exist. Anthropic enables organization webhook endpoints per organization; until they are enabled for yours, requests also return `404`. Organization webhook endpoints are in beta and are not available to organizations with HIPAA readiness enabled.

#### Headers

- `"anthropic-version": optional string`

  The version of the Claude API you want to use.

  Read more about versioning and our version history [here](https://platform.claude.com/docs/en/api/versioning?sdk=http).

- `"anthropic-beta": array of AnthropicBeta`

  This endpoint is in beta: requests must send `webhooks-2026-10-07` in this header.

  - `string`

  - `"computer-use-2024-10-22"`

  - `"computer-use-2025-01-24"`

  - `"output-128k-2025-02-19"`

  - `"mcp-client-2025-04-04"`

  - `"mcp-client-2025-11-20"`

  - `"dev-full-thinking-2025-05-14"`

  - `"interleaved-thinking-2025-05-14"`

  - `"code-execution-2025-05-22"`

  - `"context-1m-2025-08-07"`

  - `"context-management-2025-06-27"`

  - `"model-context-window-exceeded-2025-08-26"`

  - `"fast-mode-2026-02-01"`

  - `"output-300k-2026-03-24"`

  - `"user-profiles-2026-03-24"`

  - `"user-profiles-2026-08-18"`

  - `"user-profiles-2026-09-04"`

  - `"advisor-tool-2026-03-01"`

  - `"managed-agents-2026-04-01"`

  - `"dreaming-2026-04-21"`

  - `"thinking-token-count-2026-05-13"`

  - `"server-side-fallback-2026-06-01"`

  - `"server-side-fallback-2026-07-01"`

  - `"fallback-credit-2026-06-01"`

  - `"fallback-credit-2026-07-01"`

  - `"agent-memory-2026-07-22"`

  - `"mid-conversation-tool-changes-2026-07-01"`

  - `"compact-2026-01-12"`

  - `"computer-use-2025-11-24"`

  - `"mcp-tunnels-2026-06-22"`

  - `"structured-outputs-2025-11-13"`

  - `"task-budgets-2026-03-13"`

  - `"thinking-display-updates-2026-08-18"`

  - `"mid-conversation-output-config-2026-07-01"`

  - `"thinking-binding-controls-2026-08-01"`

  - `"mid-conversation-system-clear-at-2026-08-21"`

  - `"compact-2026-09-04"`

  - `"inline-tools-2026-09-15"`

  - `"mcp-client-2026-09-15"`

  - `"ce-plugins-2026-09-01"`

  - `"spend-limit-reads-2026-09-26"`

  - `"telemetry-destinations-2026-08-11"`

  - `"webhooks-2026-10-07"`

  - `"admin-user-sign-out-2026-10-08"`

  - `"message-threads-2026-08-12"`

  - `"analytics-usage-cost-2026-08-24"`

  - `"experimental-claude-tag-2026-10-21"`

  - `"admin-ip-allowlist-2026-10-22"`

  - `"ce-claude-code-managed-settings-2026-10-06"`

  - `"ce-connectors-2026-09-16"`

  - `"ce-project-tags-2026-10-09"`

  - `"efs-2026-10-01"`

  - `"google-managed-data-controls-2026-09-01"`

  - `"mcp-client-2026-11-21"`

  - `"platform-efs-attestation-2026-11-05"`

  - `"resumption-2026-10-08"`

  - `"thinking-display-titles-2026-12-01"`

  - `"user-profiles-billing-2026-10-01"`

#### Body parameters

- `enabled_events: array of "external_key.failed" or "external_key.recovered" or "external_storage.failed" or 4 more`

  The event types to deliver to the endpoint. Must list at least one.

  - `"external_key.failed"`

  - `"external_key.recovered"`

  - `"external_storage.failed"`

  - `"external_storage.recovered"`

  - `"user_profile.enforcement_action_opened"`

  - `"user_profile.enforcement_action_resolved"`

  - `"user_profile.program_status_updated"`

- `url: string`

  The HTTPS URL that deliveries are sent to.

  minLength: 1

- `description: optional string`

  Notes about the endpoint.

- `name: optional string`

  A short label for the endpoint.

#### Returns

- `BetaNewOrganizationWebhookEndpoint object`

  A new organization webhook endpoint, with its signing secret.

  - `id: string`

    ID of the webhook endpoint.

  - `created_at: string`

    When the endpoint was created, in RFC 3339 format.

    format: date-time

  - `description: string`

    Notes about the endpoint. An empty string when none were given.

  - `disabled_reason: string`

    Why Anthropic disabled the endpoint automatically. An empty string when the endpoint is enabled, or when you disabled it.

  - `enabled_events: array of "external_key.failed" or "external_key.recovered" or "external_storage.failed" or 4 more`

    The event types delivered to the endpoint.

    - `"external_key.failed"`

    - `"external_key.recovered"`

    - `"external_storage.failed"`

    - `"external_storage.recovered"`

    - `"user_profile.enforcement_action_opened"`

    - `"user_profile.enforcement_action_resolved"`

    - `"user_profile.program_status_updated"`

  - `name: string`

    A short label for the endpoint. An empty string when none was given.

  - `signing_secret: string`

    The secret Anthropic uses to sign deliveries to the endpoint (prefix `whsec_`). No other response returns it, so store it now. To replace it, regenerate the signing secret.

  - `state: BetaOrganizationWebhookEndpointState`

    Whether deliveries are sent to the endpoint.

    - `"disabled"`

    - `"enabled"`

  - `updated_at: string`

    When the endpoint was last changed, in RFC 3339 format.

    format: date-time

  - `url: string`

    The HTTPS URL that deliveries are sent to.

#### Example

```bash
curl https://api.anthropic.com/v1/organizations/webhooks \
    -H 'Content-Type: application/json' \
    -H 'anthropic-version: 2026-10-21' \
    -H 'anthropic-beta: webhooks-2026-10-07' \
    -H "Authorization: Bearer $ANTHROPIC_API_KEY" \
    -d '{
          "enabled_events": [
            "user_profile.enforcement_action_opened",
            "user_profile.enforcement_action_resolved"
          ],
          "url": "https://example.com/anthropic-webhooks",
          "name": "Enforcement actions"
        }'
```

##### Response (200)

```json
{
  "id": "id",
  "created_at": "2019-12-27T18:11:19.117Z",
  "description": "description",
  "disabled_reason": "disabled_reason",
  "enabled_events": [
    "external_key.failed"
  ],
  "name": "name",
  "signing_secret": "signing_secret",
  "state": "disabled",
  "updated_at": "2019-12-27T18:11:19.117Z",
  "url": "url"
}
```
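
Because `signing_secret` can't be read back later, it helps to save it in the same step that creates the endpoint. The following is a minimal sketch, assuming `jq` is installed and using a local file as a stand-in for a secret store. The function name `create_webhook_endpoint` and its arguments are hypothetical.

```bash
# Hypothetical helper: create an endpoint for one event type, save its
# signing secret to a file, and print the endpoint ID.
# Assumes jq is installed and ANTHROPIC_API_KEY is set.
create_webhook_endpoint() {
  local url="$1" event="$2" secret_file="$3" body response

  # Build the request body with jq so the values are escaped correctly.
  body=$(jq -n --arg url "$url" --arg event "$event" \
      '{url: $url, enabled_events: [$event]}') || return 1

  response=$(curl --silent --show-error --fail \
      https://api.anthropic.com/v1/organizations/webhooks \
      -H 'Content-Type: application/json' \
      -H 'anthropic-version: 2026-10-21' \
      -H 'anthropic-beta: webhooks-2026-10-07' \
      -H "Authorization: Bearer $ANTHROPIC_API_KEY" \
      -d "$body") || return 1

  # Assumption: a local file stands in for a secret store. The umask limits
  # a newly created file to its owner and stays inside the subshell.
  (umask 077; printf '%s\n' "$response" | jq -r '.signing_secret' > "$secret_file") || return 1

  printf '%s\n' "$response" | jq -r '.id'
}
```

For example, `create_webhook_endpoint https://example.com/anthropic-webhooks external_key.failed ./webhook.secret` prints only the ID, which keeps the secret out of terminal output and logs.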

### List Organization Webhook Endpoints

**GET** `/v1/organizations/webhooks`

List the organization's webhook endpoints.

An organization webhook endpoint belongs to the organization rather than to one of its workspaces. The list does not include webhook endpoints that belong to a workspace.

Every request must include the beta header `anthropic-beta: webhooks-2026-10-07`. A request without it returns `404`, exactly as if this API did not exist. Anthropic enables organization webhook endpoints per organization; until they are enabled for yours, requests also return `404`. Organization webhook endpoints are in beta and are not available to organizations with HIPAA readiness enabled.

#### Query parameters

- `after_id: optional string`

  ID of a webhook endpoint to use as a cursor. Returns the page of results immediately after this endpoint.

- `before_id: optional string`

  ID of a webhook endpoint to use as a cursor. Of the endpoints that come before it in list order, returns the first `limit`, not the `limit` endpoints immediately before it.

- `limit: optional number`

  Number of items to return per page, up to `100`. The default, `0`, is treated as `20`.

  default: 0, minimum: 0, maximum: 100

- `order: optional "asc" or "desc"`

  Sort order by `created_at`. Defaults to `desc`, newest first.

  - `"asc"`

  - `"desc"`
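
`before_id` does not step back one page the way `after_id` steps forward. The following local sketch models the selection rule without calling the API. The function name `page_before` and the IDs `ep1` through `ep6` are hypothetical.

```bash
# Hypothetical model of before_id: walk from the start of the list and stop
# at the cursor or after LIMIT items, whichever comes first.
# Usage: page_before BEFORE_ID LIMIT ID...
page_before() {
  local before_id="$1" limit="$2" id count=0
  shift 2

  for id in "$@"; do
    if [ "$id" = "$before_id" ] || [ "$count" -ge "$limit" ]; then
      break
    fi
    echo "$id"
    count=$((count + 1))
  done
}

# Prints ep1 and ep2 on separate lines, not ep3 and ep4.
page_before ep5 2 ep1 ep2 ep3 ep4 ep5 ep6
```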

#### Headers

- `"anthropic-version": optional string`

  The version of the Claude API you want to use.

  Read more about versioning and our version history [here](https://platform.claude.com/docs/en/api/versioning?sdk=http).

- `"anthropic-beta": array of AnthropicBeta`

  This endpoint is in beta: requests must send `webhooks-2026-10-07` in this header.

  - `string`

  - `"computer-use-2024-10-22"`

  - `"computer-use-2025-01-24"`

  - `"output-128k-2025-02-19"`

  - `"mcp-client-2025-04-04"`

  - `"mcp-client-2025-11-20"`

  - `"dev-full-thinking-2025-05-14"`

  - `"interleaved-thinking-2025-05-14"`

  - `"code-execution-2025-05-22"`

  - `"context-1m-2025-08-07"`

  - `"context-management-2025-06-27"`

  - `"model-context-window-exceeded-2025-08-26"`

  - `"fast-mode-2026-02-01"`

  - `"output-300k-2026-03-24"`

  - `"user-profiles-2026-03-24"`

  - `"user-profiles-2026-08-18"`

  - `"user-profiles-2026-09-04"`

  - `"advisor-tool-2026-03-01"`

  - `"managed-agents-2026-04-01"`

  - `"dreaming-2026-04-21"`

  - `"thinking-token-count-2026-05-13"`

  - `"server-side-fallback-2026-06-01"`

  - `"server-side-fallback-2026-07-01"`

  - `"fallback-credit-2026-06-01"`

  - `"fallback-credit-2026-07-01"`

  - `"agent-memory-2026-07-22"`

  - `"mid-conversation-tool-changes-2026-07-01"`

  - `"compact-2026-01-12"`

  - `"computer-use-2025-11-24"`

  - `"mcp-tunnels-2026-06-22"`

  - `"structured-outputs-2025-11-13"`

  - `"task-budgets-2026-03-13"`

  - `"thinking-display-updates-2026-08-18"`

  - `"mid-conversation-output-config-2026-07-01"`

  - `"thinking-binding-controls-2026-08-01"`

  - `"mid-conversation-system-clear-at-2026-08-21"`

  - `"compact-2026-09-04"`

  - `"inline-tools-2026-09-15"`

  - `"mcp-client-2026-09-15"`

  - `"ce-plugins-2026-09-01"`

  - `"spend-limit-reads-2026-09-26"`

  - `"telemetry-destinations-2026-08-11"`

  - `"webhooks-2026-10-07"`

  - `"admin-user-sign-out-2026-10-08"`

  - `"message-threads-2026-08-12"`

  - `"analytics-usage-cost-2026-08-24"`

  - `"experimental-claude-tag-2026-10-21"`

  - `"admin-ip-allowlist-2026-10-22"`

  - `"ce-claude-code-managed-settings-2026-10-06"`

  - `"ce-connectors-2026-09-16"`

  - `"ce-project-tags-2026-10-09"`

  - `"efs-2026-10-01"`

  - `"google-managed-data-controls-2026-09-01"`

  - `"mcp-client-2026-11-21"`

  - `"platform-efs-attestation-2026-11-05"`

  - `"resumption-2026-10-08"`

  - `"thinking-display-titles-2026-12-01"`

  - `"user-profiles-billing-2026-10-01"`

#### Returns

- `data: array of BetaOrganizationWebhookEndpoint`

  The organization webhook endpoints on this page.

  - `id: string`

    ID of the webhook endpoint.

  - `created_at: string`

    When the endpoint was created, in RFC 3339 format.

    format: date-time

  - `description: string`

    Notes about the endpoint. An empty string when none were given.

  - `disabled_reason: string`

    Why Anthropic disabled the endpoint automatically. An empty string when the endpoint is enabled, or when you disabled it.

  - `enabled_events: array of "external_key.failed" or "external_key.recovered" or "external_storage.failed" or 4 more`

    The event types delivered to the endpoint.

    - `"external_key.failed"`

    - `"external_key.recovered"`

    - `"external_storage.failed"`

    - `"external_storage.recovered"`

    - `"user_profile.enforcement_action_opened"`

    - `"user_profile.enforcement_action_resolved"`

    - `"user_profile.program_status_updated"`

  - `name: string`

    A short label for the endpoint. An empty string when none was given.

  - `state: BetaOrganizationWebhookEndpointState`

    Whether deliveries are sent to the endpoint.

    - `"disabled"`

    - `"enabled"`

  - `updated_at: string`

    When the endpoint was last changed, in RFC 3339 format.

    format: date-time

  - `url: string`

    The HTTPS URL that deliveries are sent to.

- `has_more: boolean`

  Whether more endpoints follow this page in list order. With `before_id`, only endpoints before the cursor count.

- `first_id: optional string or null`

  First ID in the `data` list.

- `last_id: optional string or null`

  Last ID in the `data` list. Can be used as the `after_id` for the next page.

#### Example

```bash
curl https://api.anthropic.com/v1/organizations/webhooks \
    -H 'anthropic-version: 2026-10-21' \
    -H 'anthropic-beta: webhooks-2026-10-07' \
    -H "Authorization: Bearer $ANTHROPIC_API_KEY"
```

##### Response (200)

```json
{
  "data": [
    {
      "id": "id",
      "created_at": "2019-12-27T18:11:19.117Z",
      "description": "description",
      "disabled_reason": "disabled_reason",
      "enabled_events": [
        "external_key.failed"
      ],
      "name": "name",
      "state": "disabled",
      "updated_at": "2019-12-27T18:11:19.117Z",
      "url": "url"
    }
  ],
  "has_more": true,
  "first_id": "first_id",
  "last_id": "last_id"
}
```
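
To read every endpoint, pass `last_id` as `after_id` while `has_more` is `true`. The following is a minimal sketch of that loop, assuming `jq` is installed. The function name `list_webhook_endpoints` and the page size of 20 are illustrative choices.

```bash
# Hypothetical helper: print every endpoint as one JSON object per line.
# Assumes jq is installed and ANTHROPIC_API_KEY is set.
list_webhook_endpoints() {
  local after_id="" response

  while :; do
    # --get sends the encoded pairs as query parameters.
    # after_id is left out on the first request.
    response=$(curl --silent --show-error --fail --get \
        https://api.anthropic.com/v1/organizations/webhooks \
        --data-urlencode 'limit=20' \
        ${after_id:+--data-urlencode "after_id=$after_id"} \
        -H 'anthropic-version: 2026-10-21' \
        -H 'anthropic-beta: webhooks-2026-10-07' \
        -H "Authorization: Bearer $ANTHROPIC_API_KEY") || return 1

    printf '%s\n' "$response" | jq -c '.data[]'

    # Stop on the last page, or if no cursor came back.
    [ "$(printf '%s\n' "$response" | jq -r '.has_more')" = "true" ] || break
    after_id=$(printf '%s\n' "$response" | jq -r '.last_id // empty')
    [ -n "$after_id" ] || break
  done
}
```

For example, `list_webhook_endpoints | jq -r 'select(.disabled_reason != "") | .id'` prints the IDs of endpoints that Anthropic disabled automatically.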

### Get Organization Webhook Endpoint

**GET** `/v1/organizations/webhooks/{webhook_endpoint_id}`

Retrieve an organization webhook endpoint by ID.

Every request must include the beta header `anthropic-beta: webhooks-2026-10-07`. A request without it returns `404`, exactly as if this API did not exist. Anthropic enables organization webhook endpoints per organization; until they are enabled for yours, requests also return `404`. Organization webhook endpoints are in beta and are not available to organizations with HIPAA readiness enabled.

#### Path parameters

- `webhook_endpoint_id: string`

  ID of the webhook endpoint.

  maxLength: 2048

#### Headers

- `"anthropic-version": optional string`

  The version of the Claude API you want to use.

  Read more about versioning and our version history [here](https://platform.claude.com/docs/en/api/versioning?sdk=http).

- `"anthropic-beta": array of AnthropicBeta`

  This endpoint is in beta: requests must send `webhooks-2026-10-07` in this header.

  - `string`

  - `"computer-use-2024-10-22"`

  - `"computer-use-2025-01-24"`

  - `"output-128k-2025-02-19"`

  - `"mcp-client-2025-04-04"`

  - `"mcp-client-2025-11-20"`

  - `"dev-full-thinking-2025-05-14"`

  - `"interleaved-thinking-2025-05-14"`

  - `"code-execution-2025-05-22"`

  - `"context-1m-2025-08-07"`

  - `"context-management-2025-06-27"`

  - `"model-context-window-exceeded-2025-08-26"`

  - `"fast-mode-2026-02-01"`

  - `"output-300k-2026-03-24"`

  - `"user-profiles-2026-03-24"`

  - `"user-profiles-2026-08-18"`

  - `"user-profiles-2026-09-04"`

  - `"advisor-tool-2026-03-01"`

  - `"managed-agents-2026-04-01"`

  - `"dreaming-2026-04-21"`

  - `"thinking-token-count-2026-05-13"`

  - `"server-side-fallback-2026-06-01"`

  - `"server-side-fallback-2026-07-01"`

  - `"fallback-credit-2026-06-01"`

  - `"fallback-credit-2026-07-01"`

  - `"agent-memory-2026-07-22"`

  - `"mid-conversation-tool-changes-2026-07-01"`

  - `"compact-2026-01-12"`

  - `"computer-use-2025-11-24"`

  - `"mcp-tunnels-2026-06-22"`

  - `"structured-outputs-2025-11-13"`

  - `"task-budgets-2026-03-13"`

  - `"thinking-display-updates-2026-08-18"`

  - `"mid-conversation-output-config-2026-07-01"`

  - `"thinking-binding-controls-2026-08-01"`

  - `"mid-conversation-system-clear-at-2026-08-21"`

  - `"compact-2026-09-04"`

  - `"inline-tools-2026-09-15"`

  - `"mcp-client-2026-09-15"`

  - `"ce-plugins-2026-09-01"`

  - `"spend-limit-reads-2026-09-26"`

  - `"telemetry-destinations-2026-08-11"`

  - `"webhooks-2026-10-07"`

  - `"admin-user-sign-out-2026-10-08"`

  - `"message-threads-2026-08-12"`

  - `"analytics-usage-cost-2026-08-24"`

  - `"experimental-claude-tag-2026-10-21"`

  - `"admin-ip-allowlist-2026-10-22"`

  - `"ce-claude-code-managed-settings-2026-10-06"`

  - `"ce-connectors-2026-09-16"`

  - `"ce-project-tags-2026-10-09"`

  - `"efs-2026-10-01"`

  - `"google-managed-data-controls-2026-09-01"`

  - `"mcp-client-2026-11-21"`

  - `"platform-efs-attestation-2026-11-05"`

  - `"resumption-2026-10-08"`

  - `"thinking-display-titles-2026-12-01"`

  - `"user-profiles-billing-2026-10-01"`

#### Returns

- `BetaOrganizationWebhookEndpoint object`

  A webhook endpoint that belongs to the organization rather than to one of its workspaces.

  - `id: string`

    ID of the webhook endpoint.

  - `created_at: string`

    When the endpoint was created, in RFC 3339 format.

    format: date-time

  - `description: string`

    Notes about the endpoint. An empty string when none were given.

  - `disabled_reason: string`

    Why Anthropic disabled the endpoint automatically. An empty string when the endpoint is enabled, or when you disabled it.

  - `enabled_events: array of "external_key.failed" or "external_key.recovered" or "external_storage.failed" or 4 more`

    The event types delivered to the endpoint.

    - `"external_key.failed"`

    - `"external_key.recovered"`

    - `"external_storage.failed"`

    - `"external_storage.recovered"`

    - `"user_profile.enforcement_action_opened"`

    - `"user_profile.enforcement_action_resolved"`

    - `"user_profile.program_status_updated"`

  - `name: string`

    A short label for the endpoint. An empty string when none was given.

  - `state: BetaOrganizationWebhookEndpointState`

    Whether deliveries are sent to the endpoint.

    - `"disabled"`

    - `"enabled"`

  - `updated_at: string`

    When the endpoint was last changed, in RFC 3339 format.

    format: date-time

  - `url: string`

    The HTTPS URL that deliveries are sent to.

#### Example

```bash
curl https://api.anthropic.com/v1/organizations/webhooks/$WEBHOOK_ENDPOINT_ID \
    -H 'anthropic-version: 2026-10-21' \
    -H 'anthropic-beta: webhooks-2026-10-07' \
    -H "Authorization: Bearer $ANTHROPIC_API_KEY"
```

##### Response (200)

```json
{
  "id": "id",
  "created_at": "2019-12-27T18:11:19.117Z",
  "description": "description",
  "disabled_reason": "disabled_reason",
  "enabled_events": [
    "external_key.failed"
  ],
  "name": "name",
  "state": "disabled",
  "updated_at": "2019-12-27T18:11:19.117Z",
  "url": "url"
}
```
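
Together, `state` and `disabled_reason` tell you whether an endpoint is receiving deliveries and, if not, who disabled it. This is a minimal sketch of that check. The function name `webhook_status` and its output strings are hypothetical, and the `sed` extraction assumes the field values contain no escaped quotes.

```bash
# Hypothetical helper: summarize the delivery state of the endpoint with ID $1.
webhook_status() {
  local response code body state reason
  # -w appends the HTTP status code on its own final line.
  response=$(curl -sS -w '\n%{http_code}' \
    "https://api.anthropic.com/v1/organizations/webhooks/$1" \
    -H 'anthropic-version: 2026-10-21' \
    -H 'anthropic-beta: webhooks-2026-10-07' \
    -H "Authorization: Bearer $ANTHROPIC_API_KEY") || return 1
  code=$(printf '%s\n' "$response" | tail -n 1)
  body=$(printf '%s\n' "$response" | sed '$d' | tr -d '\n')
  if [ "$code" != 200 ]; then
    printf 'request failed with HTTP %s\n' "$code" >&2
    return 1
  fi

  # Assumption: these string values contain no escaped quotes.
  state=$(printf '%s\n' "$body" |
    sed -n 's/.*"state"[[:space:]]*:[[:space:]]*"\([^"]*\)".*/\1/p')
  reason=$(printf '%s\n' "$body" |
    sed -n 's/.*"disabled_reason"[[:space:]]*:[[:space:]]*"\([^"]*\)".*/\1/p')

  if [ "$state" = enabled ]; then
    echo 'enabled'
  elif [ -n "$reason" ]; then
    printf 'disabled by Anthropic: %s\n' "$reason"
  else
    # An empty reason on a disabled endpoint means you disabled it.
    echo 'disabled by you'
  fi
}
```

A `404` from `webhook_status "$WEBHOOK_ENDPOINT_ID"` does not by itself prove the ID is wrong, because the same status is returned until the feature is enabled for your organization.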

### Update Organization Webhook Endpoint

**POST** `/v1/organizations/webhooks/{webhook_endpoint_id}`

Update an organization webhook endpoint. Only the fields you send are changed.

Every request must include the beta header `anthropic-beta: webhooks-2026-10-07`. A request without it returns `404`, exactly as if this API did not exist. Anthropic enables organization webhook endpoints per organization; until they are enabled for yours, requests also return `404`. Organization webhook endpoints are in beta and are not available to organizations with HIPAA readiness enabled.

#### Path parameters

- `webhook_endpoint_id: string`

  ID of the webhook endpoint.

  maxLength: 2048

#### Headers

- `"anthropic-version": optional string`

  The version of the Claude API you want to use.

  Read more about versioning and our version history [here](https://platform.claude.com/docs/en/api/versioning?sdk=http).

- `"anthropic-beta": array of AnthropicBeta`

  This endpoint is in beta: requests must send `webhooks-2026-10-07` in this header.

  - `string`

  - `"computer-use-2024-10-22"`

  - `"computer-use-2025-01-24"`

  - `"output-128k-2025-02-19"`

  - `"mcp-client-2025-04-04"`

  - `"mcp-client-2025-11-20"`

  - `"dev-full-thinking-2025-05-14"`

  - `"interleaved-thinking-2025-05-14"`

  - `"code-execution-2025-05-22"`

  - `"context-1m-2025-08-07"`

  - `"context-management-2025-06-27"`

  - `"model-context-window-exceeded-2025-08-26"`

  - `"fast-mode-2026-02-01"`

  - `"output-300k-2026-03-24"`

  - `"user-profiles-2026-03-24"`

  - `"user-profiles-2026-08-18"`

  - `"user-profiles-2026-09-04"`

  - `"advisor-tool-2026-03-01"`

  - `"managed-agents-2026-04-01"`

  - `"dreaming-2026-04-21"`

  - `"thinking-token-count-2026-05-13"`

  - `"server-side-fallback-2026-06-01"`

  - `"server-side-fallback-2026-07-01"`

  - `"fallback-credit-2026-06-01"`

  - `"fallback-credit-2026-07-01"`

  - `"agent-memory-2026-07-22"`

  - `"mid-conversation-tool-changes-2026-07-01"`

  - `"compact-2026-01-12"`

  - `"computer-use-2025-11-24"`

  - `"mcp-tunnels-2026-06-22"`

  - `"structured-outputs-2025-11-13"`

  - `"task-budgets-2026-03-13"`

  - `"thinking-display-updates-2026-08-18"`

  - `"mid-conversation-output-config-2026-07-01"`

  - `"thinking-binding-controls-2026-08-01"`

  - `"mid-conversation-system-clear-at-2026-08-21"`

  - `"compact-2026-09-04"`

  - `"inline-tools-2026-09-15"`

  - `"mcp-client-2026-09-15"`

  - `"ce-plugins-2026-09-01"`

  - `"spend-limit-reads-2026-09-26"`

  - `"telemetry-destinations-2026-08-11"`

  - `"webhooks-2026-10-07"`

  - `"admin-user-sign-out-2026-10-08"`

  - `"message-threads-2026-08-12"`

  - `"analytics-usage-cost-2026-08-24"`

  - `"experimental-claude-tag-2026-10-21"`

  - `"admin-ip-allowlist-2026-10-22"`

  - `"ce-claude-code-managed-settings-2026-10-06"`

  - `"ce-connectors-2026-09-16"`

  - `"ce-project-tags-2026-10-09"`

  - `"efs-2026-10-01"`

  - `"google-managed-data-controls-2026-09-01"`

  - `"mcp-client-2026-11-21"`

  - `"platform-efs-attestation-2026-11-05"`

  - `"resumption-2026-10-08"`

  - `"thinking-display-titles-2026-12-01"`

  - `"user-profiles-billing-2026-10-01"`

#### Body parameters

- `description: optional string`

  Notes about the endpoint.

- `enabled_events: optional array of "external_key.failed" or "external_key.recovered" or "external_storage.failed" or 4 more`

  The event types to deliver to the endpoint. Replaces the whole set; an empty list leaves it unchanged.

  - `"external_key.failed"`

  - `"external_key.recovered"`

  - `"external_storage.failed"`

  - `"external_storage.recovered"`

  - `"user_profile.enforcement_action_opened"`

  - `"user_profile.enforcement_action_resolved"`

  - `"user_profile.program_status_updated"`

- `name: optional string`

  A short label for the endpoint.

- `state: optional "disabled" or "enabled"`

  `disabled` stops deliveries. `enabled` resumes them and clears `disabled_reason`. Events that happen while the endpoint is disabled are never delivered.

  - `"disabled"`

  - `"enabled"`

- `url: optional string`

  The HTTPS URL that deliveries are sent to.

  minLength: 1

#### Returns

- `BetaOrganizationWebhookEndpoint object`

  A webhook endpoint that belongs to the organization rather than to one of its workspaces.

  - `id: string`

    ID of the webhook endpoint.

  - `created_at: string`

    When the endpoint was created, in RFC 3339 format.

    format: date-time

  - `description: string`

    Notes about the endpoint. An empty string when none were given.

  - `disabled_reason: string`

    Why Anthropic disabled the endpoint automatically. An empty string when the endpoint is enabled, or when you disabled it.

  - `enabled_events: array of "external_key.failed" or "external_key.recovered" or "external_storage.failed" or 4 more`

    The event types delivered to the endpoint.

    - `"external_key.failed"`

    - `"external_key.recovered"`

    - `"external_storage.failed"`

    - `"external_storage.recovered"`

    - `"user_profile.enforcement_action_opened"`

    - `"user_profile.enforcement_action_resolved"`

    - `"user_profile.program_status_updated"`

  - `name: string`

    A short label for the endpoint. An empty string when none was given.

  - `state: BetaOrganizationWebhookEndpointState`

    Whether deliveries are sent to the endpoint.

    - `"disabled"`

    - `"enabled"`

  - `updated_at: string`

    When the endpoint was last changed, in RFC 3339 format.

    format: date-time

  - `url: string`

    The HTTPS URL that deliveries are sent to.

#### Example

```bash
curl https://api.anthropic.com/v1/organizations/webhooks/$WEBHOOK_ENDPOINT_ID \
    -H 'Content-Type: application/json' \
    -H 'anthropic-version: 2026-10-21' \
    -H 'anthropic-beta: webhooks-2026-10-07' \
    -H "Authorization: Bearer $ANTHROPIC_API_KEY" \
    -d '{}'
```

##### Response (200)

```json
{
  "id": "id",
  "created_at": "2019-12-27T18:11:19.117Z",
  "description": "description",
  "disabled_reason": "disabled_reason",
  "enabled_events": [
    "external_key.failed"
  ],
  "name": "name",
  "state": "disabled",
  "updated_at": "2019-12-27T18:11:19.117Z",
  "url": "url"
}
```
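
Because only the fields you send are changed, a typical update carries a small body. The sketch below shows three such bodies: pausing deliveries, resuming them, and replacing the event set. All function names are hypothetical, and the chosen pair of events is only an illustration.

```bash
# Hypothetical helper: send the JSON body $2 as an update to endpoint $1.
# curl uses POST automatically when -d is given.
update_webhook() {
  curl -sS --fail "https://api.anthropic.com/v1/organizations/webhooks/$1" \
    -H 'Content-Type: application/json' \
    -H 'anthropic-version: 2026-10-21' \
    -H 'anthropic-beta: webhooks-2026-10-07' \
    -H "Authorization: Bearer $ANTHROPIC_API_KEY" \
    -d "$2"
}

# Stop deliveries. Events that happen while disabled are never delivered.
pause_webhook() {
  update_webhook "$1" '{"state": "disabled"}'
}

# Resume deliveries and clear disabled_reason.
resume_webhook() {
  update_webhook "$1" '{"state": "enabled"}'
}

# Replace the whole event set with these two (illustrative) event types.
subscribe_key_events_only() {
  update_webhook "$1" '{"enabled_events": ["external_key.failed", "external_key.recovered"]}'
}
```

To add one event type without dropping the others, send the current `enabled_events` plus the new type. To stop all deliveries, set `state` to `disabled`, since an empty `enabled_events` list leaves the set unchanged.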

### Delete Organization Webhook Endpoint

**DELETE** `/v1/organizations/webhooks/{webhook_endpoint_id}`

Delete an organization webhook endpoint.

Every request must include the beta header `anthropic-beta: webhooks-2026-10-07`. A request without it returns `404`, exactly as if this API did not exist. Anthropic enables organization webhook endpoints per organization; until they are enabled for yours, requests also return `404`. Organization webhook endpoints are in beta and are not available to organizations with HIPAA readiness enabled.

#### Path parameters

- `webhook_endpoint_id: string`

  ID of the webhook endpoint.

  maxLength: 2048

#### Headers

- `"anthropic-version": optional string`

  The version of the Claude API you want to use.

  Read more about versioning and our version history [here](https://platform.claude.com/docs/en/api/versioning?sdk=http).

- `"anthropic-beta": array of AnthropicBeta`

  This endpoint is in beta: requests must send `webhooks-2026-10-07` in this header.

  - `string`

  - `"computer-use-2024-10-22"`

  - `"computer-use-2025-01-24"`

  - `"output-128k-2025-02-19"`

  - `"mcp-client-2025-04-04"`

  - `"mcp-client-2025-11-20"`

  - `"dev-full-thinking-2025-05-14"`

  - `"interleaved-thinking-2025-05-14"`

  - `"code-execution-2025-05-22"`

  - `"context-1m-2025-08-07"`

  - `"context-management-2025-06-27"`

  - `"model-context-window-exceeded-2025-08-26"`

  - `"fast-mode-2026-02-01"`

  - `"output-300k-2026-03-24"`

  - `"user-profiles-2026-03-24"`

  - `"user-profiles-2026-08-18"`

  - `"user-profiles-2026-09-04"`

  - `"advisor-tool-2026-03-01"`

  - `"managed-agents-2026-04-01"`

  - `"dreaming-2026-04-21"`

  - `"thinking-token-count-2026-05-13"`

  - `"server-side-fallback-2026-06-01"`

  - `"server-side-fallback-2026-07-01"`

  - `"fallback-credit-2026-06-01"`

  - `"fallback-credit-2026-07-01"`

  - `"agent-memory-2026-07-22"`

  - `"mid-conversation-tool-changes-2026-07-01"`

  - `"compact-2026-01-12"`

  - `"computer-use-2025-11-24"`

  - `"mcp-tunnels-2026-06-22"`

  - `"structured-outputs-2025-11-13"`

  - `"task-budgets-2026-03-13"`

  - `"thinking-display-updates-2026-08-18"`

  - `"mid-conversation-output-config-2026-07-01"`

  - `"thinking-binding-controls-2026-08-01"`

  - `"mid-conversation-system-clear-at-2026-08-21"`

  - `"compact-2026-09-04"`

  - `"inline-tools-2026-09-15"`

  - `"mcp-client-2026-09-15"`

  - `"ce-plugins-2026-09-01"`

  - `"spend-limit-reads-2026-09-26"`

  - `"telemetry-destinations-2026-08-11"`

  - `"webhooks-2026-10-07"`

  - `"admin-user-sign-out-2026-10-08"`

  - `"message-threads-2026-08-12"`

  - `"analytics-usage-cost-2026-08-24"`

  - `"experimental-claude-tag-2026-10-21"`

  - `"admin-ip-allowlist-2026-10-22"`

  - `"ce-claude-code-managed-settings-2026-10-06"`

  - `"ce-connectors-2026-09-16"`

  - `"ce-project-tags-2026-10-09"`

  - `"efs-2026-10-01"`

  - `"google-managed-data-controls-2026-09-01"`

  - `"mcp-client-2026-11-21"`

  - `"platform-efs-attestation-2026-11-05"`

  - `"resumption-2026-10-08"`

  - `"thinking-display-titles-2026-12-01"`

  - `"user-profiles-billing-2026-10-01"`

#### Returns

- `BetaDeletedOrganizationWebhookEndpoint object`

  A deleted organization webhook endpoint.

  - `type: "webhook_endpoint_deleted"`

    Always `webhook_endpoint_deleted`.

    default: webhook_endpoint_deleted

  - `webhook_endpoint_id: string`

    ID of the deleted webhook endpoint.

  - `id: string`

    **Deprecated**: Use `webhook_endpoint_id` instead; `id` always has the same value.

    ID of the deleted webhook endpoint.

#### Errors

Any method can also return the general [HTTP errors](https://platform.claude.com/docs/en/api/errors?sdk=http).

Each code below is the value of `error.details.error_code` in the response body.

- `sandbox_egress_restricted` (HTTP status 403)

  The request came from a Claude sandbox with restricted network access, and such sandboxes are not allowed to make this request. Send it from outside the sandbox, or from a sandbox with unrestricted network access.

#### Example

```bash
curl https://api.anthropic.com/v1/organizations/webhooks/$WEBHOOK_ENDPOINT_ID \
    -X DELETE \
    -H 'anthropic-version: 2026-10-21' \
    -H 'anthropic-beta: webhooks-2026-10-07' \
    -H "Authorization: Bearer $ANTHROPIC_API_KEY"
```

##### Response (200)

```json
{
  "id": "id",
  "type": "webhook_endpoint_deleted",
  "webhook_endpoint_id": "webhook_endpoint_id"
}
```
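
A script can branch on `error.details.error_code` to separate the sandbox restriction from other failures. This is a minimal sketch: the function name `delete_webhook` and its exit statuses are hypothetical, and it assumes `error_code` appears only once in the error body.

```bash
# Hypothetical helper: delete endpoint $1.
# Returns 0 on success, 2 for sandbox_egress_restricted, 1 for other failures.
delete_webhook() {
  local response code body error_code
  # -w appends the HTTP status code on its own final line.
  response=$(curl -sS -X DELETE -w '\n%{http_code}' \
    "https://api.anthropic.com/v1/organizations/webhooks/$1" \
    -H 'anthropic-version: 2026-10-21' \
    -H 'anthropic-beta: webhooks-2026-10-07' \
    -H "Authorization: Bearer $ANTHROPIC_API_KEY") || return 1
  code=$(printf '%s\n' "$response" | tail -n 1)
  body=$(printf '%s\n' "$response" | sed '$d' | tr -d '\n')

  if [ "$code" = 200 ]; then
    # Read webhook_endpoint_id rather than the deprecated id field.
    printf '%s\n' "$body" |
      sed -n 's/.*"webhook_endpoint_id"[[:space:]]*:[[:space:]]*"\([^"]*\)".*/deleted \1/p'
    return 0
  fi

  # Assumption: error_code appears once, under error.details.
  error_code=$(printf '%s\n' "$body" |
    sed -n 's/.*"error_code"[[:space:]]*:[[:space:]]*"\([^"]*\)".*/\1/p')
  if [ "$error_code" = sandbox_egress_restricted ]; then
    echo 'retry from outside the restricted sandbox' >&2
    return 2
  fi
  printf 'request failed with HTTP %s\n' "$code" >&2
  return 1
}
```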

### Regenerate Organization Webhook Endpoint Signing Secret

**POST** `/v1/organizations/webhooks/{webhook_endpoint_id}/regenerate_signing_secret`

Replace an organization webhook endpoint's signing secret. The old secret stops working immediately. The new secret is returned only in this response.

Every request must include the beta header `anthropic-beta: webhooks-2026-10-07`. A request without it returns `404`, exactly as if this API did not exist. Anthropic enables organization webhook endpoints per organization; until they are enabled for yours, requests also return `404`. Organization webhook endpoints are in beta and are not available to organizations with HIPAA readiness enabled.

#### Path parameters

- `webhook_endpoint_id: string`

  ID of the webhook endpoint.

  maxLength: 2048

#### Headers

- `"anthropic-version": optional string`

  The version of the Claude API you want to use.

  Read more about versioning and our version history [here](https://platform.claude.com/docs/en/api/versioning?sdk=http).

- `"anthropic-beta": array of AnthropicBeta`

  This endpoint is in beta: requests must send `webhooks-2026-10-07` in this header.

  - `string`

  - `"computer-use-2024-10-22"`

  - `"computer-use-2025-01-24"`

  - `"output-128k-2025-02-19"`

  - `"mcp-client-2025-04-04"`

  - `"mcp-client-2025-11-20"`

  - `"dev-full-thinking-2025-05-14"`

  - `"interleaved-thinking-2025-05-14"`

  - `"code-execution-2025-05-22"`

  - `"context-1m-2025-08-07"`

  - `"context-management-2025-06-27"`

  - `"model-context-window-exceeded-2025-08-26"`

  - `"fast-mode-2026-02-01"`

  - `"output-300k-2026-03-24"`

  - `"user-profiles-2026-03-24"`

  - `"user-profiles-2026-08-18"`

  - `"user-profiles-2026-09-04"`

  - `"advisor-tool-2026-03-01"`

  - `"managed-agents-2026-04-01"`

  - `"dreaming-2026-04-21"`

  - `"thinking-token-count-2026-05-13"`

  - `"server-side-fallback-2026-06-01"`

  - `"server-side-fallback-2026-07-01"`

  - `"fallback-credit-2026-06-01"`

  - `"fallback-credit-2026-07-01"`

  - `"agent-memory-2026-07-22"`

  - `"mid-conversation-tool-changes-2026-07-01"`

  - `"compact-2026-01-12"`

  - `"computer-use-2025-11-24"`

  - `"mcp-tunnels-2026-06-22"`

  - `"structured-outputs-2025-11-13"`

  - `"task-budgets-2026-03-13"`

  - `"thinking-display-updates-2026-08-18"`

  - `"mid-conversation-output-config-2026-07-01"`

  - `"thinking-binding-controls-2026-08-01"`

  - `"mid-conversation-system-clear-at-2026-08-21"`

  - `"compact-2026-09-04"`

  - `"inline-tools-2026-09-15"`

  - `"mcp-client-2026-09-15"`

  - `"ce-plugins-2026-09-01"`

  - `"spend-limit-reads-2026-09-26"`

  - `"telemetry-destinations-2026-08-11"`

  - `"webhooks-2026-10-07"`

  - `"admin-user-sign-out-2026-10-08"`

  - `"message-threads-2026-08-12"`

  - `"analytics-usage-cost-2026-08-24"`

  - `"experimental-claude-tag-2026-10-21"`

  - `"admin-ip-allowlist-2026-10-22"`

  - `"ce-claude-code-managed-settings-2026-10-06"`

  - `"ce-connectors-2026-09-16"`

  - `"ce-project-tags-2026-10-09"`

  - `"efs-2026-10-01"`

  - `"google-managed-data-controls-2026-09-01"`

  - `"mcp-client-2026-11-21"`

  - `"platform-efs-attestation-2026-11-05"`

  - `"resumption-2026-10-08"`

  - `"thinking-display-titles-2026-12-01"`

  - `"user-profiles-billing-2026-10-01"`

#### Returns

- `BetaOrganizationWebhookEndpointSigningSecret object`

  An organization webhook endpoint's new signing secret.

  - `signing_secret: string`

    The new signing secret. Deliveries are signed with it from now on, and no other response returns it.

#### Errors

Any method can also return the general [HTTP errors](https://platform.claude.com/docs/en/api/errors?sdk=http).

Each code below is the value of `error.details.error_code` in the response body.

- `sandbox_egress_restricted` (HTTP status 403)

  The request came from a Claude sandbox with restricted network access, and such sandboxes are not allowed to make this request. Send it from outside the sandbox, or from a sandbox with unrestricted network access.

#### Example

```bash
curl https://api.anthropic.com/v1/organizations/webhooks/$WEBHOOK_ENDPOINT_ID/regenerate_signing_secret \
    -X POST \
    -H 'Content-Length: 0' \
    -H 'anthropic-version: 2026-10-21' \
    -H 'anthropic-beta: webhooks-2026-10-07' \
    -H "Authorization: Bearer $ANTHROPIC_API_KEY"
```

##### Response (200)

```json
{
  "signing_secret": "signing_secret"
}
```
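
Since no other response returns the new secret, it helps to have somewhere to store it before you send the request. The sketch below assumes a local file is an acceptable place for the secret; a secrets manager may suit your setup better. The function name `rotate_signing_secret` is hypothetical.

```bash
# Hypothetical helper: regenerate the secret for endpoint $1 and save the
# JSON response to file $2. Assumption: a local file is acceptable storage.
rotate_signing_secret() {
  local tmp
  # Create the file first, so an unwritable directory fails before the old
  # secret is replaced. mktemp makes it readable only by the owner.
  tmp=$(mktemp "$2.XXXXXX") || return 1

  if curl -sS --fail -X POST \
    "https://api.anthropic.com/v1/organizations/webhooks/$1/regenerate_signing_secret" \
    -H 'Content-Length: 0' \
    -H 'anthropic-version: 2026-10-21' \
    -H 'anthropic-beta: webhooks-2026-10-07' \
    -H "Authorization: Bearer $ANTHROPIC_API_KEY" > "$tmp"; then
    # Overwrite the previous file only after the request succeeds.
    mv "$tmp" "$2"
  else
    rm -f "$tmp"
    return 1
  fi
}
```

After `rotate_signing_secret "$WEBHOOK_ENDPOINT_ID" secret.json` succeeds, update the receiving service right away, because deliveries are signed with the new secret from then on.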

## Organization › Apps › Project Tag Keys

### List Project Tag Keys

**GET** `/v1/organizations/apps/project_tag_keys`

List the organization's tag keys, newest first.

**Accepted credentials:** an organization-level Admin API key with the `read:project_tags` scope.

Every request must include the beta header `anthropic-beta: ce-project-tags-2026-10-09`. The SDKs and the `ant` CLI send it for you. A request without it, or from an organization that doesn't have access to project tags, returns `404`. The Admin API for project tags is in beta for eligible Claude Enterprise organizations. See [Before you begin](https://platform.claude.com/docs/en/manage-claude/project-tags?sdk=http#before-you-begin).

#### Query parameters

- `include_archived: optional boolean`

  Whether to include archived tag keys. Defaults to `false`.

  default: false

- `limit: optional number`

  Number of items to return per page.

  Defaults to `20`. Ranges from `1` to `1000`.

  default: 20, minimum: 1, maximum: 1000

- `page: optional string`

  Cursor from the previous response's `next_page`. Send it with the same `include_archived` value as the request that returned it; otherwise, the request returns `400`.

  maxLength: 1024

#### Headers

- `"anthropic-version": optional string`

  The version of the Claude API you want to use.

  Read more about versioning and our version history [here](https://platform.claude.com/docs/en/api/versioning?sdk=http).

- `"anthropic-beta": array of AnthropicBeta`

  This endpoint is in beta: requests must send `ce-project-tags-2026-10-09` in this header.

  - `string`

  - `"computer-use-2024-10-22"`

  - `"computer-use-2025-01-24"`

  - `"output-128k-2025-02-19"`

  - `"mcp-client-2025-04-04"`

  - `"mcp-client-2025-11-20"`

  - `"dev-full-thinking-2025-05-14"`

  - `"interleaved-thinking-2025-05-14"`

  - `"code-execution-2025-05-22"`

  - `"context-1m-2025-08-07"`

  - `"context-management-2025-06-27"`

  - `"model-context-window-exceeded-2025-08-26"`

  - `"fast-mode-2026-02-01"`

  - `"output-300k-2026-03-24"`

  - `"user-profiles-2026-03-24"`

  - `"user-profiles-2026-08-18"`

  - `"user-profiles-2026-09-04"`

  - `"advisor-tool-2026-03-01"`

  - `"managed-agents-2026-04-01"`

  - `"dreaming-2026-04-21"`

  - `"thinking-token-count-2026-05-13"`

  - `"server-side-fallback-2026-06-01"`

  - `"server-side-fallback-2026-07-01"`

  - `"fallback-credit-2026-06-01"`

  - `"fallback-credit-2026-07-01"`

  - `"agent-memory-2026-07-22"`

  - `"mid-conversation-tool-changes-2026-07-01"`

  - `"compact-2026-01-12"`

  - `"computer-use-2025-11-24"`

  - `"mcp-tunnels-2026-06-22"`

  - `"structured-outputs-2025-11-13"`

  - `"task-budgets-2026-03-13"`

  - `"thinking-display-updates-2026-08-18"`

  - `"mid-conversation-output-config-2026-07-01"`

  - `"thinking-binding-controls-2026-08-01"`

  - `"mid-conversation-system-clear-at-2026-08-21"`

  - `"compact-2026-09-04"`

  - `"inline-tools-2026-09-15"`

  - `"mcp-client-2026-09-15"`

  - `"ce-plugins-2026-09-01"`

  - `"spend-limit-reads-2026-09-26"`

  - `"telemetry-destinations-2026-08-11"`

  - `"webhooks-2026-10-07"`

  - `"admin-user-sign-out-2026-10-08"`

  - `"message-threads-2026-08-12"`

  - `"analytics-usage-cost-2026-08-24"`

  - `"experimental-claude-tag-2026-10-21"`

  - `"admin-ip-allowlist-2026-10-22"`

  - `"ce-claude-code-managed-settings-2026-10-06"`

  - `"ce-connectors-2026-09-16"`

  - `"ce-project-tags-2026-10-09"`

  - `"efs-2026-10-01"`

  - `"google-managed-data-controls-2026-09-01"`

  - `"mcp-client-2026-11-21"`

  - `"platform-efs-attestation-2026-11-05"`

  - `"resumption-2026-10-08"`

  - `"thinking-display-titles-2026-12-01"`

  - `"user-profiles-billing-2026-10-01"`

#### Returns

- `data: array of BetaProjectTagKey`

  Tag keys on this page, newest first.

  - `type: "project_tag_key"`

    Object type. Always `project_tag_key`.

    default: project_tag_key

  - `id: string`

    ID of the tag key (prefixed `tkey_`).

  - `allow_any_value: boolean`

    Whether a project can be given a value that is not on the key's list. If `true`, any valid value is allowed except the archived values on the key's list. If `false`, only the active values on the key's list are allowed.

  - `allow_on_chats_and_sessions: boolean`

    Whether the tag key is also allowed on chats and sessions. Always `false` while the key is archived.

  - `archived_at: string or null`

    RFC 3339 datetime at which the tag key was archived, or `null` while it is active.

    format: date-time

  - `created_at: string`

    RFC 3339 datetime at which the tag key was created.

    format: date-time

  - `key: string`

    The key's name, as it appears in a project's `tags`.

- `next_page: string or null`

  Opaque cursor for the next page, or `null` if there are no more results. Pass it as `page`.

#### Errors

Any method can also return the general [HTTP errors](https://platform.claude.com/docs/en/api/errors?sdk=http).

Each code below is the value of `error.details.error_code` in the response body.

- `cmek_key_disabled` (HTTP status 400)

  The workspace's customer-managed encryption key is disabled or revoked. Re-enable the key, then retry.

- `sandbox_egress_restricted` (HTTP status 403)

  The request came from a Claude sandbox with restricted network access, and such sandboxes are not allowed to make this request. Send it from outside the sandbox, or from a sandbox with unrestricted network access.

#### Example

```bash
curl https://api.anthropic.com/v1/organizations/apps/project_tag_keys \
    -H 'anthropic-version: 2026-10-21' \
    -H 'anthropic-beta: ce-project-tags-2026-10-09' \
    -H "Authorization: Bearer $ANTHROPIC_API_KEY"
```

##### Response (200)

```json
{
  "data": [
    {
      "id": "id",
      "allow_any_value": true,
      "allow_on_chats_and_sessions": true,
      "archived_at": "2019-12-27T18:11:19.117Z",
      "created_at": "2019-12-27T18:11:19.117Z",
      "key": "key",
      "type": "project_tag_key"
    }
  ],
  "next_page": "next_page"
}
```
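
To read every tag key, a client can follow `next_page` until it is `null`, repeating the same `include_archived` value on each request. This is a minimal sketch: the function name `list_all_tag_keys` is hypothetical, the page size of `100` is an arbitrary choice within the allowed range, and `jq` reads the cursor from each response.

```bash
# Hypothetical helper: print each page of tag keys.
# $1 is the include_archived value ("true" or "false", default "false").
list_all_tag_keys() {
  local archived="${1:-false}" cursor="" page
  while :; do
    # Send the same include_archived on every page, or the API returns 400.
    set -- --data-urlencode "include_archived=$archived" --data-urlencode 'limit=100'
    if [ -n "$cursor" ]; then
      set -- "$@" --data-urlencode "page=$cursor"
    fi
    page=$(curl -sS --fail -G \
      https://api.anthropic.com/v1/organizations/apps/project_tag_keys \
      -H 'anthropic-version: 2026-10-21' \
      -H 'anthropic-beta: ce-project-tags-2026-10-09' \
      -H "Authorization: Bearer $ANTHROPIC_API_KEY" \
      "$@") || return 1
    printf '%s\n' "$page"

    # A null next_page produces no output, so cursor is empty.
    cursor=$(printf '%s' "$page" | jq -r '.next_page // empty')
    [ -n "$cursor" ] || return 0
  done
}
```

For example, `list_all_tag_keys true` includes archived keys on every page.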

### Get Project Tag Key

**GET** `/v1/organizations/apps/project_tag_keys/{project_tag_key_id}`

Retrieve a tag key, whether or not it is archived.

**Accepted credentials:** an organization-level Admin API key with the `read:project_tags` scope.

Every request must include the beta header `anthropic-beta: ce-project-tags-2026-10-09`. The SDKs and the `ant` CLI send it for you. A request without it, or from an organization that doesn't have access to project tags, returns `404`. The Admin API for project tags is in beta for eligible Claude Enterprise organizations. See [Before you begin](https://platform.claude.com/docs/en/manage-claude/project-tags?sdk=http#before-you-begin).

#### Path parameters

- `project_tag_key_id: string`

  ID of the tag key (prefixed `tkey_`).

#### Headers

- `"anthropic-version": optional string`

  The version of the Claude API you want to use.

  Read more about versioning and our version history [here](https://platform.claude.com/docs/en/api/versioning?sdk=http).

- `"anthropic-beta": array of AnthropicBeta`

  This endpoint is in beta: requests must send `ce-project-tags-2026-10-09` in this header.

  - `string`

  - `"computer-use-2024-10-22"`

  - `"computer-use-2025-01-24"`

  - `"output-128k-2025-02-19"`

  - `"mcp-client-2025-04-04"`

  - `"mcp-client-2025-11-20"`

  - `"dev-full-thinking-2025-05-14"`

  - `"interleaved-thinking-2025-05-14"`

  - `"code-execution-2025-05-22"`

  - `"context-1m-2025-08-07"`

  - `"context-management-2025-06-27"`

  - `"model-context-window-exceeded-2025-08-26"`

  - `"fast-mode-2026-02-01"`

  - `"output-300k-2026-03-24"`

  - `"user-profiles-2026-03-24"`

  - `"user-profiles-2026-08-18"`

  - `"user-profiles-2026-09-04"`

  - `"advisor-tool-2026-03-01"`

  - `"managed-agents-2026-04-01"`

  - `"dreaming-2026-04-21"`

  - `"thinking-token-count-2026-05-13"`

  - `"server-side-fallback-2026-06-01"`

  - `"server-side-fallback-2026-07-01"`

  - `"fallback-credit-2026-06-01"`

  - `"fallback-credit-2026-07-01"`

  - `"agent-memory-2026-07-22"`

  - `"mid-conversation-tool-changes-2026-07-01"`

  - `"compact-2026-01-12"`

  - `"computer-use-2025-11-24"`

  - `"mcp-tunnels-2026-06-22"`

  - `"structured-outputs-2025-11-13"`

  - `"task-budgets-2026-03-13"`

  - `"thinking-display-updates-2026-08-18"`

  - `"mid-conversation-output-config-2026-07-01"`

  - `"thinking-binding-controls-2026-08-01"`

  - `"mid-conversation-system-clear-at-2026-08-21"`

  - `"compact-2026-09-04"`

  - `"inline-tools-2026-09-15"`

  - `"mcp-client-2026-09-15"`

  - `"ce-plugins-2026-09-01"`

  - `"spend-limit-reads-2026-09-26"`

  - `"telemetry-destinations-2026-08-11"`

  - `"webhooks-2026-10-07"`

  - `"admin-user-sign-out-2026-10-08"`

  - `"message-threads-2026-08-12"`

  - `"analytics-usage-cost-2026-08-24"`

  - `"experimental-claude-tag-2026-10-21"`

  - `"admin-ip-allowlist-2026-10-22"`

  - `"ce-claude-code-managed-settings-2026-10-06"`

  - `"ce-connectors-2026-09-16"`

  - `"ce-project-tags-2026-10-09"`

  - `"efs-2026-10-01"`

  - `"google-managed-data-controls-2026-09-01"`

  - `"mcp-client-2026-11-21"`

  - `"platform-efs-attestation-2026-11-05"`

  - `"resumption-2026-10-08"`

  - `"thinking-display-titles-2026-12-01"`

  - `"user-profiles-billing-2026-10-01"`

#### Returns

- `BetaProjectTagKey object`

  One tag key the organization defined in claude.ai.

  - `type: "project_tag_key"`

    Object type. Always `project_tag_key`.

    default: project_tag_key

  - `id: string`

    ID of the tag key (prefixed `tkey_`).

  - `allow_any_value: boolean`

    Whether a project can be given a value that is not on the key's list. If `true`, any valid value is allowed except the archived values on the key's list. If `false`, only the active values on the key's list are allowed.

  - `allow_on_chats_and_sessions: boolean`

    Whether the tag key is also allowed on chats and sessions. Always `false` while the key is archived.

  - `archived_at: string or null`

    RFC 3339 datetime at which the tag key was archived, or `null` while it is active.

    format: date-time

  - `created_at: string`

    RFC 3339 datetime at which the tag key was created.

    format: date-time

  - `key: string`

    The key's name, as it appears in a project's `tags`.

#### Errors

Any method can also return the general [HTTP errors](https://platform.claude.com/docs/en/api/errors?sdk=http).

Each code below is the value of `error.details.error_code` in the response body.

- `cmek_key_disabled` (HTTP status 400)

  The workspace's customer-managed encryption key is disabled or revoked. Re-enable the key, then retry.

- `sandbox_egress_restricted` (HTTP status 403)

  The request came from a Claude sandbox with restricted network access, and such sandboxes are not allowed to make this request. Send it from outside the sandbox, or from a sandbox with unrestricted network access.

#### Example

```bash
curl https://api.anthropic.com/v1/organizations/apps/project_tag_keys/$PROJECT_TAG_KEY_ID \
    -H 'anthropic-version: 2026-10-21' \
    -H 'anthropic-beta: ce-project-tags-2026-10-09' \
    -H "Authorization: Bearer $ANTHROPIC_API_KEY"
```

##### Response (200)

```json
{
  "id": "id",
  "allow_any_value": true,
  "allow_on_chats_and_sessions": true,
  "archived_at": "2019-12-27T18:11:19.117Z",
  "created_at": "2019-12-27T18:11:19.117Z",
  "key": "key",
  "type": "project_tag_key"
}
```
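
Because this endpoint also returns archived keys, a caller may want to check `archived_at` as well as `allow_any_value`. The following minimal sketch reduces a key to a one-line summary. The function name `describe_tag_key` and its output strings are hypothetical, and `grep` stands in for a real JSON parser.

```bash
# Hypothetical helper: summarize the tag key with ID $1.
describe_tag_key() {
  local response body status rule
  response=$(curl -sS --fail \
    "https://api.anthropic.com/v1/organizations/apps/project_tag_keys/$1" \
    -H 'anthropic-version: 2026-10-21' \
    -H 'anthropic-beta: ce-project-tags-2026-10-09' \
    -H "Authorization: Bearer $ANTHROPIC_API_KEY") || return 1
  body=$(printf '%s' "$response" | tr -d '\n')

  # archived_at is null while the key is active.
  status=archived
  if printf '%s\n' "$body" | grep -q '"archived_at"[[:space:]]*:[[:space:]]*null'; then
    status=active
  fi

  # allow_any_value decides whether unlisted values are accepted.
  rule='active listed values only'
  if printf '%s\n' "$body" | grep -q '"allow_any_value"[[:space:]]*:[[:space:]]*true'; then
    rule='any valid value except archived listed values'
  fi

  printf '%s: %s\n' "$status" "$rule"
}
```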

## Organization › Apps › Project Tag Keys › Values

### List Project Tag Values

**GET** `/v1/organizations/apps/project_tag_keys/{project_tag_key_id}/values`

List the values on a tag key's list, ordered by their lowercase form.

If the key's `allow_any_value` is `true`, the request returns a `400` with error code `tag_key_not_list`, even if the key still has a list from before it was switched to allow any value.

**Accepted credentials:** an organization-level Admin API key with the `read:project_tags` scope.

Every request must include the beta header `anthropic-beta: ce-project-tags-2026-10-09`. The SDKs and the `ant` CLI send it for you. A request without it, or from an organization that doesn't have access to project tags, returns `404`. The Admin API for project tags is in beta for eligible Claude Enterprise organizations. See [Before you begin](https://platform.claude.com/docs/en/manage-claude/project-tags?sdk=http#before-you-begin).

#### Path parameters

- `project_tag_key_id: string`

  ID of the tag key (prefixed `tkey_`).

#### Query parameters

- `include_archived: optional boolean`

  Whether to include archived values. Defaults to `false`.

  default: false

- `limit: optional number`

  Number of items to return per page.

  Defaults to `20`. Ranges from `1` to `100`.

  default: 20, minimum: 1, maximum: 100

- `page: optional string`

  Cursor from the previous response's `next_page`. Send it with the same `include_archived` and `prefix` values as the request that returned it; otherwise, the request returns `400`.

  maxLength: 48000

- `prefix: optional string`

  Only return values that begin with this text, ignoring letter case. Must be 1 to 256 characters.

  minLength: 1, maxLength: 256
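
The following is a minimal sketch of walking every page while holding the filters constant. The function name `list_all_tag_values` is hypothetical, and the sketch uses `jq` to read the cursor from each response.

```bash
# Hypothetical helper: print each page of a tag key's values, one response body per page.
# Usage: list_all_tag_values TAG_KEY_ID [PREFIX]
list_all_tag_values() {
  local key_id=$1 prefix=${2:-} page='' body
  local url="https://api.anthropic.com/v1/organizations/apps/project_tag_keys/$key_id/values"

  while :; do
    # Send the same include_archived and prefix on every request.
    local args=(--data-urlencode 'limit=100' --data-urlencode 'include_archived=true')
    if [[ -n $prefix ]]; then args+=(--data-urlencode "prefix=$prefix"); fi
    if [[ -n $page ]]; then args+=(--data-urlencode "page=$page"); fi

    # --get moves the URL-encoded data into the query string.
    body=$(curl --silent --show-error --fail --get "$url" "${args[@]}" \
        -H 'anthropic-version: 2026-10-21' \
        -H 'anthropic-beta: ce-project-tags-2026-10-09' \
        -H "Authorization: Bearer $ANTHROPIC_API_KEY") || return 1
    printf '%s\n' "$body"

    # A null next_page leaves page empty, which ends the loop.
    page=$(jq -r '.next_page // empty' <<<"$body")
    [[ -n $page ]] || break
  done
}
```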

#### Headers

- `"anthropic-version": optional string`

  The version of the Claude API you want to use.

  Read more about versioning and our version history [here](https://platform.claude.com/docs/en/api/versioning?sdk=http).

- `"anthropic-beta": array of AnthropicBeta`

  This endpoint is in beta: requests must send `ce-project-tags-2026-10-09` in this header.

  - `string`

  - `"computer-use-2024-10-22"`

  - `"computer-use-2025-01-24"`

  - `"output-128k-2025-02-19"`

  - `"mcp-client-2025-04-04"`

  - `"mcp-client-2025-11-20"`

  - `"dev-full-thinking-2025-05-14"`

  - `"interleaved-thinking-2025-05-14"`

  - `"code-execution-2025-05-22"`

  - `"context-1m-2025-08-07"`

  - `"context-management-2025-06-27"`

  - `"model-context-window-exceeded-2025-08-26"`

  - `"fast-mode-2026-02-01"`

  - `"output-300k-2026-03-24"`

  - `"user-profiles-2026-03-24"`

  - `"user-profiles-2026-08-18"`

  - `"user-profiles-2026-09-04"`

  - `"advisor-tool-2026-03-01"`

  - `"managed-agents-2026-04-01"`

  - `"dreaming-2026-04-21"`

  - `"thinking-token-count-2026-05-13"`

  - `"server-side-fallback-2026-06-01"`

  - `"server-side-fallback-2026-07-01"`

  - `"fallback-credit-2026-06-01"`

  - `"fallback-credit-2026-07-01"`

  - `"agent-memory-2026-07-22"`

  - `"mid-conversation-tool-changes-2026-07-01"`

  - `"compact-2026-01-12"`

  - `"computer-use-2025-11-24"`

  - `"mcp-tunnels-2026-06-22"`

  - `"structured-outputs-2025-11-13"`

  - `"task-budgets-2026-03-13"`

  - `"thinking-display-updates-2026-08-18"`

  - `"mid-conversation-output-config-2026-07-01"`

  - `"thinking-binding-controls-2026-08-01"`

  - `"mid-conversation-system-clear-at-2026-08-21"`

  - `"compact-2026-09-04"`

  - `"inline-tools-2026-09-15"`

  - `"mcp-client-2026-09-15"`

  - `"ce-plugins-2026-09-01"`

  - `"spend-limit-reads-2026-09-26"`

  - `"telemetry-destinations-2026-08-11"`

  - `"webhooks-2026-10-07"`

  - `"admin-user-sign-out-2026-10-08"`

  - `"message-threads-2026-08-12"`

  - `"analytics-usage-cost-2026-08-24"`

  - `"experimental-claude-tag-2026-10-21"`

  - `"admin-ip-allowlist-2026-10-22"`

  - `"ce-claude-code-managed-settings-2026-10-06"`

  - `"ce-connectors-2026-09-16"`

  - `"ce-project-tags-2026-10-09"`

  - `"efs-2026-10-01"`

  - `"google-managed-data-controls-2026-09-01"`

  - `"mcp-client-2026-11-21"`

  - `"platform-efs-attestation-2026-11-05"`

  - `"resumption-2026-10-08"`

  - `"thinking-display-titles-2026-12-01"`

  - `"user-profiles-billing-2026-10-01"`

#### Returns

- `data: array of BetaProjectTagValue`

  The values on this page, sorted by their lowercase form.

  - `type: "project_tag_value"`

    Object type. Always `project_tag_value`.

    default: project_tag_value

  - `archived_at: string or null`

    RFC 3339 datetime at which the value was archived, or `null` while it is active.

    format: date-time

  - `created_at: string`

    RFC 3339 datetime at which the tag key first had this value, whether it was added to the list or set on a project.

    format: date-time

  - `project_tag_key_id: string`

    ID of the tag key the value belongs to (prefixed `tkey_`).

  - `value: string`

    The value's text. Unique within its tag key and matched exactly, including letter case.

- `next_page: string or null`

  Opaque cursor for the next page, or `null` if there are no more results. Pass it as `page`.

#### Errors

Any method can also return the general [HTTP errors](https://platform.claude.com/docs/en/api/errors?sdk=http).

Each code below is the value of `error.details.error_code` in the response body.

- `cmek_key_disabled` (HTTP status 400)

  The workspace's customer-managed encryption key is disabled or revoked. Re-enable the key, then retry.

- `tag_key_not_list` (HTTP status 400)

  The tag key accepts any value, so this API does not list its values or add values to it. An owner can switch it to a list in claude.ai's settings.

- `sandbox_egress_restricted` (HTTP status 403)

  The request came from a Claude sandbox with restricted network access, and such a sandbox is not allowed to make this request. Send the request from outside the sandbox, or from a sandbox with unrestricted network access.
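
As a sketch of handling these codes, the hypothetical `explain_error` function below reads `error_code` from an error body and prints the matching remedy. The sample body is trimmed to the `error.details.error_code` path and is not a complete error response.

```bash
# Hypothetical helper: map an error response body to a next step.
# Usage: explain_error RESPONSE_BODY
explain_error() {
  local code=''
  # Read the code from error.details.error_code.
  code=$(jq -r '.error.details.error_code // empty' <<<"$1")

  case $code in
    cmek_key_disabled) echo 'Re-enable the encryption key, then retry.' ;;
    tag_key_not_list) echo 'Ask an owner to switch the key to a list.' ;;
    sandbox_egress_restricted) echo 'Send the request from outside the sandbox.' ;;
    # No endpoint-specific code: fall back to the general HTTP errors.
    *) echo 'Check the HTTP status.' ;;
  esac
}

# Trimmed, illustrative error body.
explain_error '{"error": {"details": {"error_code": "tag_key_not_list"}}}'
# Ask an owner to switch the key to a list.
```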

#### Example

```bash
curl "https://api.anthropic.com/v1/organizations/apps/project_tag_keys/$PROJECT_TAG_KEY_ID/values" \
    -H 'anthropic-version: 2026-10-21' \
    -H 'anthropic-beta: ce-project-tags-2026-10-09' \
    -H "Authorization: Bearer $ANTHROPIC_API_KEY"
```

##### Response (200)

```json
{
  "data": [
    {
      "archived_at": "2019-12-27T18:11:19.117Z",
      "created_at": "2019-12-27T18:11:19.117Z",
      "project_tag_key_id": "project_tag_key_id",
      "type": "project_tag_value",
      "value": "value"
    }
  ],
  "next_page": "next_page"
}
```

### Add Project Tag Value

**POST** `/v1/organizations/apps/project_tag_keys/{project_tag_key_id}/values`

Add a value to a tag key's list. If the value is already on the list, it is returned unchanged. An archived value stays archived, so check `archived_at` in the response.

If the key's `allow_any_value` is `true`, the request returns a `400` with error code `tag_key_not_list`. If the key is archived, it returns a `400` with error code `tag_key_archived`.

**Accepted credentials:** an organization-level Admin API key with the `write:project_tags` scope.

Every request must include the beta header `anthropic-beta: ce-project-tags-2026-10-09`. The SDKs and the `ant` CLI send it for you. A request without it, or from an organization that doesn't have access to project tags, returns `404`. The Admin API for project tags is in beta for eligible Claude Enterprise organizations. See [Before you begin](https://platform.claude.com/docs/en/manage-claude/project-tags?sdk=http#before-you-begin).

A write that returns `503` may still have been applied. It is safe to retry.
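
One way to retry on `503` is sketched below. The function name `post_with_retry`, the four-attempt limit, and the exponential delays are assumptions for illustration, not values the API prescribes.

```bash
# Hypothetical helper: POST JSON, retrying only on 503.
# Usage: post_with_retry URL JSON_BODY
post_with_retry() {
  local url=$1 data=$2 attempt out status
  local max_attempts=4  # assumption: tune for your workload

  for (( attempt = 1; attempt <= max_attempts; attempt++ )); do
    # Append the HTTP status on its own final line.
    out=$(curl --silent --show-error --write-out '\n%{http_code}' "$url" \
        -H 'Content-Type: application/json' \
        -H 'anthropic-version: 2026-10-21' \
        -H 'anthropic-beta: ce-project-tags-2026-10-09' \
        -H "Authorization: Bearer $ANTHROPIC_API_KEY" \
        -d "$data") || return 1
    status=${out##*$'\n'}

    if [[ $status != 503 ]]; then
      printf '%s\n' "${out%$'\n'*}"  # the body, without the status line
      if [[ $status == 2?? ]]; then return 0; fi
      return 1
    fi

    # Wait 2, 4, then 8 seconds; skip the wait after the last attempt.
    if (( attempt < max_attempts )); then sleep $(( 2 ** attempt )); fi
  done
  return 1
}
```

The loop checks the status itself rather than using curl's `--retry` option, because `--retry` also retries other transient statuses such as `500` and `504`.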

#### Path parameters

- `project_tag_key_id: string`

  ID of the tag key (prefixed `tkey_`).

#### Headers

- `"anthropic-version": optional string`

  The version of the Claude API you want to use.

  Read more about versioning and our version history [here](https://platform.claude.com/docs/en/api/versioning?sdk=http).

- `"anthropic-beta": array of AnthropicBeta`

  This endpoint is in beta: requests must send `ce-project-tags-2026-10-09` in this header.

  - `string`

  - `"computer-use-2024-10-22"`

  - `"computer-use-2025-01-24"`

  - `"output-128k-2025-02-19"`

  - `"mcp-client-2025-04-04"`

  - `"mcp-client-2025-11-20"`

  - `"dev-full-thinking-2025-05-14"`

  - `"interleaved-thinking-2025-05-14"`

  - `"code-execution-2025-05-22"`

  - `"context-1m-2025-08-07"`

  - `"context-management-2025-06-27"`

  - `"model-context-window-exceeded-2025-08-26"`

  - `"fast-mode-2026-02-01"`

  - `"output-300k-2026-03-24"`

  - `"user-profiles-2026-03-24"`

  - `"user-profiles-2026-08-18"`

  - `"user-profiles-2026-09-04"`

  - `"advisor-tool-2026-03-01"`

  - `"managed-agents-2026-04-01"`

  - `"dreaming-2026-04-21"`

  - `"thinking-token-count-2026-05-13"`

  - `"server-side-fallback-2026-06-01"`

  - `"server-side-fallback-2026-07-01"`

  - `"fallback-credit-2026-06-01"`

  - `"fallback-credit-2026-07-01"`

  - `"agent-memory-2026-07-22"`

  - `"mid-conversation-tool-changes-2026-07-01"`

  - `"compact-2026-01-12"`

  - `"computer-use-2025-11-24"`

  - `"mcp-tunnels-2026-06-22"`

  - `"structured-outputs-2025-11-13"`

  - `"task-budgets-2026-03-13"`

  - `"thinking-display-updates-2026-08-18"`

  - `"mid-conversation-output-config-2026-07-01"`

  - `"thinking-binding-controls-2026-08-01"`

  - `"mid-conversation-system-clear-at-2026-08-21"`

  - `"compact-2026-09-04"`

  - `"inline-tools-2026-09-15"`

  - `"mcp-client-2026-09-15"`

  - `"ce-plugins-2026-09-01"`

  - `"spend-limit-reads-2026-09-26"`

  - `"telemetry-destinations-2026-08-11"`

  - `"webhooks-2026-10-07"`

  - `"admin-user-sign-out-2026-10-08"`

  - `"message-threads-2026-08-12"`

  - `"analytics-usage-cost-2026-08-24"`

  - `"experimental-claude-tag-2026-10-21"`

  - `"admin-ip-allowlist-2026-10-22"`

  - `"ce-claude-code-managed-settings-2026-10-06"`

  - `"ce-connectors-2026-09-16"`

  - `"ce-project-tags-2026-10-09"`

  - `"efs-2026-10-01"`

  - `"google-managed-data-controls-2026-09-01"`

  - `"mcp-client-2026-11-21"`

  - `"platform-efs-attestation-2026-11-05"`

  - `"resumption-2026-10-08"`

  - `"thinking-display-titles-2026-12-01"`

  - `"user-profiles-billing-2026-10-01"`

#### Body parameters

- `value: string`

  The value to add, 1 to 256 characters. It is compared with existing values exactly, including letter case. A value that's already on the list is returned unchanged, and an archived value stays archived, so check `archived_at` in the response.

  minLength: 1, maxLength: 256
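
Because a successful response does not guarantee that the value is active, a caller might check `archived_at` as in this sketch. The function name `add_tag_value` and its `active` and `archived` outputs are hypothetical.

```bash
# Hypothetical helper: add a value, then report whether it is usable.
# Usage: add_tag_value TAG_KEY_ID VALUE
add_tag_value() {
  local key_id=$1 escaped body
  local active_re='"archived_at"[[:space:]]*:[[:space:]]*null'

  # Escape backslashes and double quotes for JSON. Control characters are
  # not valid in tag values, so they are not handled here.
  escaped=$(printf '%s' "$2" | sed 's/[\\"]/\\&/g')

  body=$(curl --silent --show-error --fail \
      "https://api.anthropic.com/v1/organizations/apps/project_tag_keys/$key_id/values" \
      -H 'Content-Type: application/json' \
      -H 'anthropic-version: 2026-10-21' \
      -H 'anthropic-beta: ce-project-tags-2026-10-09' \
      -H "Authorization: Bearer $ANTHROPIC_API_KEY" \
      -d "{\"value\": \"$escaped\"}") || return 1

  # archived_at is null while the value is active.
  if [[ $body =~ $active_re ]]; then echo active; else echo archived; fi
}
```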

#### Returns

- `BetaProjectTagValue object`

  One of a tag key's listed values.

  - `type: "project_tag_value"`

    Object type. Always `project_tag_value`.

    default: project_tag_value

  - `archived_at: string or null`

    RFC 3339 datetime at which the value was archived, or `null` while it is active.

    format: date-time

  - `created_at: string`

    RFC 3339 datetime at which the tag key first had this value, whether it was added to the list or set on a project.

    format: date-time

  - `project_tag_key_id: string`

    ID of the tag key the value belongs to (prefixed `tkey_`).

  - `value: string`

    The value's text. Unique within its tag key and matched exactly, including letter case.

#### Errors

Any method can also return the general [HTTP errors](https://platform.claude.com/docs/en/api/errors?sdk=http).

Each code below is the value of `error.details.error_code` in the response body.

- `cmek_key_disabled` (HTTP status 400)

  The workspace's customer-managed encryption key is disabled or revoked. Re-enable the key, then retry.

- `invalid_tag_value` (HTTP status 400)

  A tag value is invalid. A value must be a string of 1 to 256 characters with no leading or trailing whitespace, no `anthropic:` prefix in any letter case, and no control, line-break, invisible, or blank-looking characters. When updating a project's tags, `null` is also accepted and removes the key's value.

- `tag_key_archived` (HTTP status 400)

  The tag key is archived. Values cannot be added to it, and a project's value for it can only be removed or sent back unchanged.

- `tag_key_not_list` (HTTP status 400)

  The tag key accepts any value, so this API does not list its values or add values to it. An owner can switch it to a list in claude.ai's settings.

- `too_many_listed_tag_values` (HTTP status 400)

  The tag key already has the maximum number of active values on its list. Archive values in claude.ai's settings first.

- `sandbox_egress_restricted` (HTTP status 403)

  The request came from a Claude sandbox with restricted network access, and such a sandbox is not allowed to make this request. Send the request from outside the sandbox, or from a sandbox with unrestricted network access.
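
A client can catch some `invalid_tag_value` errors before sending a request. The hypothetical check below is a partial sketch: it assumes Bash 4 or later and a UTF-8 locale for character counts, and it does not detect invisible or blank-looking characters, so the API response remains the final word.

```bash
# Hypothetical pre-check: returns 0 if the value passes the local rules.
# Partial: invisible and blank-looking characters are not detected.
looks_like_valid_tag_value() {
  local value=$1

  # 1 to 256 characters (assumes a UTF-8 locale, so characters are counted rather than bytes).
  (( ${#value} >= 1 && ${#value} <= 256 )) || return 1
  # No leading or trailing whitespace.
  if [[ $value == [[:space:]]* || $value == *[[:space:]] ]]; then return 1; fi
  # No "anthropic:" prefix in any letter case (${value,,} needs Bash 4+).
  if [[ ${value,,} == anthropic:* ]]; then return 1; fi
  # No control characters, which include newline and carriage return.
  if [[ $value == *[[:cntrl:]]* ]]; then return 1; fi
  return 0
}

looks_like_valid_tag_value 'Anthropic:internal' || echo rejected
# rejected
```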

#### Example

```bash
curl "https://api.anthropic.com/v1/organizations/apps/project_tag_keys/$PROJECT_TAG_KEY_ID/values" \
    -H 'Content-Type: application/json' \
    -H 'anthropic-version: 2026-10-21' \
    -H 'anthropic-beta: ce-project-tags-2026-10-09' \
    -H "Authorization: Bearer $ANTHROPIC_API_KEY" \
    -d '{
          "value": "x"
        }'
```

##### Response (200)

```json
{
  "archived_at": "2019-12-27T18:11:19.117Z",
  "created_at": "2019-12-27T18:11:19.117Z",
  "project_tag_key_id": "project_tag_key_id",
  "type": "project_tag_value",
  "value": "value"
}
```

## Organization › Apps › Projects › Tags

### Get Project Tags

**GET** `/v1/organizations/apps/projects/{claude_project_id}/tags`

Retrieve a project's tags.

Not every project can have tags. See [Which projects can have tags](https://platform.claude.com/docs/en/manage-claude/project-tags?sdk=http#which-projects-can-have-tags).

**Accepted credentials:** an organization-level Admin API key with the `read:project_tags` scope.

Every request must include the beta header `anthropic-beta: ce-project-tags-2026-10-09`. The SDKs and the `ant` CLI send it for you. A request without it, or from an organization that doesn't have access to project tags, returns `404`. The Admin API for project tags is in beta for eligible Claude Enterprise organizations. See [Before you begin](https://platform.claude.com/docs/en/manage-claude/project-tags?sdk=http#before-you-begin).

#### Path parameters

- `claude_project_id: string`

  ID of the project. Treat it as an opaque string. These endpoints don't list projects. To get the ID, see [Find a project's ID](https://platform.claude.com/docs/en/manage-claude/project-tags?sdk=http#find-a-projects-id).

#### Headers

- `"anthropic-version": optional string`

  The version of the Claude API you want to use.

  Read more about versioning and our version history [here](https://platform.claude.com/docs/en/api/versioning?sdk=http).

- `"anthropic-beta": array of AnthropicBeta`

  This endpoint is in beta: requests must send `ce-project-tags-2026-10-09` in this header.

  - `string`

  - `"computer-use-2024-10-22"`

  - `"computer-use-2025-01-24"`

  - `"output-128k-2025-02-19"`

  - `"mcp-client-2025-04-04"`

  - `"mcp-client-2025-11-20"`

  - `"dev-full-thinking-2025-05-14"`

  - `"interleaved-thinking-2025-05-14"`

  - `"code-execution-2025-05-22"`

  - `"context-1m-2025-08-07"`

  - `"context-management-2025-06-27"`

  - `"model-context-window-exceeded-2025-08-26"`

  - `"fast-mode-2026-02-01"`

  - `"output-300k-2026-03-24"`

  - `"user-profiles-2026-03-24"`

  - `"user-profiles-2026-08-18"`

  - `"user-profiles-2026-09-04"`

  - `"advisor-tool-2026-03-01"`

  - `"managed-agents-2026-04-01"`

  - `"dreaming-2026-04-21"`

  - `"thinking-token-count-2026-05-13"`

  - `"server-side-fallback-2026-06-01"`

  - `"server-side-fallback-2026-07-01"`

  - `"fallback-credit-2026-06-01"`

  - `"fallback-credit-2026-07-01"`

  - `"agent-memory-2026-07-22"`

  - `"mid-conversation-tool-changes-2026-07-01"`

  - `"compact-2026-01-12"`

  - `"computer-use-2025-11-24"`

  - `"mcp-tunnels-2026-06-22"`

  - `"structured-outputs-2025-11-13"`

  - `"task-budgets-2026-03-13"`

  - `"thinking-display-updates-2026-08-18"`

  - `"mid-conversation-output-config-2026-07-01"`

  - `"thinking-binding-controls-2026-08-01"`

  - `"mid-conversation-system-clear-at-2026-08-21"`

  - `"compact-2026-09-04"`

  - `"inline-tools-2026-09-15"`

  - `"mcp-client-2026-09-15"`

  - `"ce-plugins-2026-09-01"`

  - `"spend-limit-reads-2026-09-26"`

  - `"telemetry-destinations-2026-08-11"`

  - `"webhooks-2026-10-07"`

  - `"admin-user-sign-out-2026-10-08"`

  - `"message-threads-2026-08-12"`

  - `"analytics-usage-cost-2026-08-24"`

  - `"experimental-claude-tag-2026-10-21"`

  - `"admin-ip-allowlist-2026-10-22"`

  - `"ce-claude-code-managed-settings-2026-10-06"`

  - `"ce-connectors-2026-09-16"`

  - `"ce-project-tags-2026-10-09"`

  - `"efs-2026-10-01"`

  - `"google-managed-data-controls-2026-09-01"`

  - `"mcp-client-2026-11-21"`

  - `"platform-efs-attestation-2026-11-05"`

  - `"resumption-2026-10-08"`

  - `"thinking-display-titles-2026-12-01"`

  - `"user-profiles-billing-2026-10-01"`

#### Returns

- `BetaProjectTags object`

  A project's tags.

  - `type: "project_tags"`

    Object type. Always `project_tags`.

    default: project_tags

  - `claude_project_id: string`

    The project's ID. Treat it as an opaque string.

  - `tags: map[string]`

    The project's tags. Each name is a tag key's `key`, and each value is the project's value for that key. Archived keys are included. A key with no value is absent, and the object is empty when the project has no tags.

#### Errors

Any method can also return the general [HTTP errors](https://platform.claude.com/docs/en/api/errors?sdk=http).

Each code below is the value of `error.details.error_code` in the response body.

- `cmek_key_disabled` (HTTP status 400)

  The workspace's customer-managed encryption key is disabled or revoked. Re-enable the key, then retry.

- `sandbox_egress_restricted` (HTTP status 403)

  The request came from a Claude sandbox with restricted network access, and such a sandbox is not allowed to make this request. Send the request from outside the sandbox, or from a sandbox with unrestricted network access.

#### Example

```bash
curl "https://api.anthropic.com/v1/organizations/apps/projects/$CLAUDE_PROJECT_ID/tags" \
    -H 'anthropic-version: 2026-10-21' \
    -H 'anthropic-beta: ce-project-tags-2026-10-09' \
    -H "Authorization: Bearer $ANTHROPIC_API_KEY"
```

##### Response (200)

```json
{
  "claude_project_id": "claude_project_id",
  "tags": {
    "foo": "string"
  },
  "type": "project_tags"
}
```

### Update Project Tags

**POST** `/v1/organizations/apps/projects/{claude_project_id}/tags`

Set or remove a project's tags. The changes are merged into the project's existing tags, and keys you don't name keep their values.

Not every project can have tags. See [Which projects can have tags](https://platform.claude.com/docs/en/manage-claude/project-tags?sdk=http#which-projects-can-have-tags).

A tag set using an upgraded project's classic ID stays on the classic project and is not applied to the upgraded project.

The update is atomic for the project named in the request: either all of the changes apply or none do. A project can have values for at most 16 tag keys, including archived keys. The limit applies to the result of the merge, so a project at the limit can remove one tag and add another in a single request.
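
These merge rules can be modeled locally. The sketch below is not the server's implementation: the `apply_tag_changes` function, its `key=value` and bare `key` argument syntax, and the `team` and `region` keys are hypothetical. It assumes Bash 4 or later for associative arrays.

```bash
# Hypothetical starting tags.
declare -A tags=([team]=search [region]=emea)

# Local model only. "key=value" sets a value; a bare "key" stands in for null.
apply_tag_changes() {
  local -A result=()
  local key change

  # Start from the current tags so that unnamed keys keep their values.
  for key in "${!tags[@]}"; do result[$key]=${tags[$key]}; done

  for change in "$@"; do
    if [[ $change == *=* ]]; then
      result[${change%%=*}]=${change#*=}
    else
      unset "result[$change]"
    fi
  done

  # The limit applies to the merged result; on failure, nothing is changed.
  (( ${#result[@]} <= 16 )) || return 1

  tags=()
  for key in "${!result[@]}"; do tags[$key]=${result[$key]}; done
}

apply_tag_changes team=ads region
echo "${#tags[@]} tag, team=${tags[team]}"
# 1 tag, team=ads
```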

**Accepted credentials:** an organization-level Admin API key with the `write:project_tags` scope.

Every request must include the beta header `anthropic-beta: ce-project-tags-2026-10-09`. The SDKs and the `ant` CLI send it for you. A request without it, or from an organization that doesn't have access to project tags, returns `404`. The Admin API for project tags is in beta for eligible Claude Enterprise organizations. See [Before you begin](https://platform.claude.com/docs/en/manage-claude/project-tags?sdk=http#before-you-begin).

A write that returns `503` may still have been applied. It is safe to retry.

#### Path parameters

- `claude_project_id: string`

  ID of the project. Treat it as an opaque string. These endpoints don't list projects. To get the ID, see [Find a project's ID](https://platform.claude.com/docs/en/manage-claude/project-tags?sdk=http#find-a-projects-id).

#### Headers

- `"anthropic-version": optional string`

  The version of the Claude API you want to use.

  Read more about versioning and our version history [here](https://platform.claude.com/docs/en/api/versioning?sdk=http).

- `"anthropic-beta": array of AnthropicBeta`

  This endpoint is in beta: requests must send `ce-project-tags-2026-10-09` in this header.

  - `string`

  - `"computer-use-2024-10-22"`

  - `"computer-use-2025-01-24"`

  - `"output-128k-2025-02-19"`

  - `"mcp-client-2025-04-04"`

  - `"mcp-client-2025-11-20"`

  - `"dev-full-thinking-2025-05-14"`

  - `"interleaved-thinking-2025-05-14"`

  - `"code-execution-2025-05-22"`

  - `"context-1m-2025-08-07"`

  - `"context-management-2025-06-27"`

  - `"model-context-window-exceeded-2025-08-26"`

  - `"fast-mode-2026-02-01"`

  - `"output-300k-2026-03-24"`

  - `"user-profiles-2026-03-24"`

  - `"user-profiles-2026-08-18"`

  - `"user-profiles-2026-09-04"`

  - `"advisor-tool-2026-03-01"`

  - `"managed-agents-2026-04-01"`

  - `"dreaming-2026-04-21"`

  - `"thinking-token-count-2026-05-13"`

  - `"server-side-fallback-2026-06-01"`

  - `"server-side-fallback-2026-07-01"`

  - `"fallback-credit-2026-06-01"`

  - `"fallback-credit-2026-07-01"`

  - `"agent-memory-2026-07-22"`

  - `"mid-conversation-tool-changes-2026-07-01"`

  - `"compact-2026-01-12"`

  - `"computer-use-2025-11-24"`

  - `"mcp-tunnels-2026-06-22"`

  - `"structured-outputs-2025-11-13"`

  - `"task-budgets-2026-03-13"`

  - `"thinking-display-updates-2026-08-18"`

  - `"mid-conversation-output-config-2026-07-01"`

  - `"thinking-binding-controls-2026-08-01"`

  - `"mid-conversation-system-clear-at-2026-08-21"`

  - `"compact-2026-09-04"`

  - `"inline-tools-2026-09-15"`

  - `"mcp-client-2026-09-15"`

  - `"ce-plugins-2026-09-01"`

  - `"spend-limit-reads-2026-09-26"`

  - `"telemetry-destinations-2026-08-11"`

  - `"webhooks-2026-10-07"`

  - `"admin-user-sign-out-2026-10-08"`

  - `"message-threads-2026-08-12"`

  - `"analytics-usage-cost-2026-08-24"`

  - `"experimental-claude-tag-2026-10-21"`

  - `"admin-ip-allowlist-2026-10-22"`

  - `"ce-claude-code-managed-settings-2026-10-06"`

  - `"ce-connectors-2026-09-16"`

  - `"ce-project-tags-2026-10-09"`

  - `"efs-2026-10-01"`

  - `"google-managed-data-controls-2026-09-01"`

  - `"mcp-client-2026-11-21"`

  - `"platform-efs-attestation-2026-11-05"`

  - `"resumption-2026-10-08"`

  - `"thinking-display-titles-2026-12-01"`

  - `"user-profiles-billing-2026-10-01"`

#### Body parameters

- `tags: map[string]`

  Changes to merge into the project's tags, naming at most 64 tag keys. Each name must match a tag key's `key` exactly, including letter case. A string of 1 to 256 characters sets or replaces the tag key's value, and `null` removes it. Tag keys that you don't name keep their values, and `{}` changes nothing.
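
For example, a single request can set one tag and remove another. In this sketch, the function name and the `team` and `region` tag keys are hypothetical; substitute keys that exist in your organization.

```bash
# Hypothetical example: set "team" and remove "region" in one request.
# Usage: set_team_remove_region CLAUDE_PROJECT_ID
set_team_remove_region() {
  # A JSON null (unquoted) removes the value; other keys are left untouched.
  curl --silent --show-error --fail \
      "https://api.anthropic.com/v1/organizations/apps/projects/$1/tags" \
      -H 'Content-Type: application/json' \
      -H 'anthropic-version: 2026-10-21' \
      -H 'anthropic-beta: ce-project-tags-2026-10-09' \
      -H "Authorization: Bearer $ANTHROPIC_API_KEY" \
      -d '{"tags": {"team": "ads", "region": null}}'
}
```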

#### Returns

- `BetaProjectTags object`

  A project's tags.

  - `type: "project_tags"`

    Object type. Always `project_tags`.

    default: project_tags

  - `claude_project_id: string`

    The project's ID. Treat it as an opaque string.

  - `tags: map[string]`

    The project's tags. Each name is a tag key's `key`, and each value is the project's value for that key. Archived keys are included. A key with no value is absent, and the object is empty when the project has no tags.

#### Errors

Any method can also return the general [HTTP errors](https://platform.claude.com/docs/en/api/errors?sdk=http).

Each code below is the value of `error.details.error_code` in the response body.

- `cmek_key_disabled` (HTTP status 400)

  The workspace's customer-managed encryption key is disabled or revoked. Re-enable the key, then retry.

- `invalid_tag_value` (HTTP status 400)

  A tag value is invalid. A value must be a string of 1 to 256 characters with no leading or trailing whitespace, no `anthropic:` prefix in any letter case, and no control, line-break, invisible, or blank-looking characters. `null` is also accepted and removes the key's value.

- `tag_key_archived` (HTTP status 400)

  The tag key is archived. Values cannot be added to it, and a project's value for it can only be removed or sent back unchanged.

- `tag_value_archived` (HTTP status 400)

  The tag key accepts any value except the archived values on its list, and this value is archived. Only a project that already has the value can keep it. Use another value.

- `tag_value_not_on_list` (HTTP status 400)

  The tag key accepts only the active values on its list or the value the project already has. Add the value to the list first. If the value is archived, it must be made active again in claude.ai's settings.

- `too_many_unlisted_tag_values` (HTTP status 400)

  The tag key accepts any value and has reached its limit of distinct values that are not on its list. Use a value the key has had before, use another tag key, or have an owner switch the key to a list in claude.ai's settings and then add the value to that list.

- `unknown_tag_key` (HTTP status 400)

  A name in `tags` does not match the `key` of any of the organization's tag keys. The match is exact and case-sensitive.

- `sandbox_egress_restricted` (HTTP status 403)

  The request came from a Claude sandbox with restricted network access, and such a sandbox is not allowed to make this request. Send the request from outside the sandbox, or from a sandbox with unrestricted network access.
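
One possible recovery from `tag_value_not_on_list` is to add the value to the list and retry once. The function `set_tag_adding_value` is hypothetical, and the sketch assumes the key and value need no JSON escaping. It stops if the value turns out to be archived, because adding it again does not reactivate it.

```bash
# Hypothetical helper: set a tag, adding the value to the key's list if needed.
# Usage: set_tag_adding_value CLAUDE_PROJECT_ID TAG_KEY_ID KEY VALUE
set_tag_adding_value() {
  local project_id=$1 key_id=$2 key=$3 value=$4 body added
  local base='https://api.anthropic.com/v1/organizations/apps'
  local headers=(
    -H 'Content-Type: application/json'
    -H 'anthropic-version: 2026-10-21'
    -H 'anthropic-beta: ce-project-tags-2026-10-09'
    -H "Authorization: Bearer $ANTHROPIC_API_KEY"
  )
  # Assumption: key and value need no JSON escaping.
  local update="{\"tags\": {\"$key\": \"$value\"}}"
  local missing_re='"error_code"[[:space:]]*:[[:space:]]*"tag_value_not_on_list"'
  local active_re='"archived_at"[[:space:]]*:[[:space:]]*null'
  local success_re='"type"[[:space:]]*:[[:space:]]*"project_tags"'

  # No --fail here: the error body is needed to read error_code.
  body=$(curl --silent --show-error "$base/projects/$project_id/tags" \
      "${headers[@]}" -d "$update") || return 1

  if [[ $body =~ $missing_re ]]; then
    added=$(curl --silent --show-error --fail "$base/project_tag_keys/$key_id/values" \
        "${headers[@]}" -d "{\"value\": \"$value\"}") || return 1
    # An archived value stays archived, so retrying the update would fail again.
    [[ $added =~ $active_re ]] || return 1
    body=$(curl --silent --show-error "$base/projects/$project_id/tags" \
        "${headers[@]}" -d "$update") || return 1
  fi

  printf '%s\n' "$body"
  # Succeed only if the final response is a project_tags object.
  [[ $body =~ $success_re ]]
}
```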

#### Example

```bash
curl "https://api.anthropic.com/v1/organizations/apps/projects/$CLAUDE_PROJECT_ID/tags" \
    -H 'Content-Type: application/json' \
    -H 'anthropic-version: 2026-10-21' \
    -H 'anthropic-beta: ce-project-tags-2026-10-09' \
    -H "Authorization: Bearer $ANTHROPIC_API_KEY" \
    -d '{
          "tags": {
            "foo": "x"
          }
        }'
```

##### Response (200)

```json
{
  "claude_project_id": "claude_project_id",
  "tags": {
    "foo": "string"
  },
  "type": "project_tags"
}
```

## Organization › Claude Code › Managed Settings › Configuration

### Get Claude Code Managed Settings Configuration

**GET** `/v1/organizations/claude_code/managed_settings/configuration`

Retrieve the organization's Claude Code managed settings mode and RBAC Group order.

**Accepted credentials:** an organization-level Admin API key with the `read:claude_code_managed_settings` scope.

Every request must include the beta header `anthropic-beta: ce-claude-code-managed-settings-2026-10-06`. A request without it, or from an organization not enabled for this beta, returns `404`. The Claude Code Managed Settings API is in beta and is available to Claude Enterprise organizations only.

#### Headers

- `"anthropic-version": optional string`

  The version of the Claude API you want to use.

  Read more about versioning and our version history [here](https://platform.claude.com/docs/en/api/versioning?sdk=http).

- `"anthropic-beta": array of AnthropicBeta`

  This endpoint is in beta: requests must send `ce-claude-code-managed-settings-2026-10-06` in this header.

  - `string`

  - `"computer-use-2024-10-22"`

  - `"computer-use-2025-01-24"`

  - `"output-128k-2025-02-19"`

  - `"mcp-client-2025-04-04"`

  - `"mcp-client-2025-11-20"`

  - `"dev-full-thinking-2025-05-14"`

  - `"interleaved-thinking-2025-05-14"`

  - `"code-execution-2025-05-22"`

  - `"context-1m-2025-08-07"`

  - `"context-management-2025-06-27"`

  - `"model-context-window-exceeded-2025-08-26"`

  - `"fast-mode-2026-02-01"`

  - `"output-300k-2026-03-24"`

  - `"user-profiles-2026-03-24"`

  - `"user-profiles-2026-08-18"`

  - `"user-profiles-2026-09-04"`

  - `"advisor-tool-2026-03-01"`

  - `"managed-agents-2026-04-01"`

  - `"dreaming-2026-04-21"`

  - `"thinking-token-count-2026-05-13"`

  - `"server-side-fallback-2026-06-01"`

  - `"server-side-fallback-2026-07-01"`

  - `"fallback-credit-2026-06-01"`

  - `"fallback-credit-2026-07-01"`

  - `"agent-memory-2026-07-22"`

  - `"mid-conversation-tool-changes-2026-07-01"`

  - `"compact-2026-01-12"`

  - `"computer-use-2025-11-24"`

  - `"mcp-tunnels-2026-06-22"`

  - `"structured-outputs-2025-11-13"`

  - `"task-budgets-2026-03-13"`

  - `"thinking-display-updates-2026-08-18"`

  - `"mid-conversation-output-config-2026-07-01"`

  - `"thinking-binding-controls-2026-08-01"`

  - `"mid-conversation-system-clear-at-2026-08-21"`

  - `"compact-2026-09-04"`

  - `"inline-tools-2026-09-15"`

  - `"mcp-client-2026-09-15"`

  - `"ce-plugins-2026-09-01"`

  - `"spend-limit-reads-2026-09-26"`

  - `"telemetry-destinations-2026-08-11"`

  - `"webhooks-2026-10-07"`

  - `"admin-user-sign-out-2026-10-08"`

  - `"message-threads-2026-08-12"`

  - `"analytics-usage-cost-2026-08-24"`

  - `"experimental-claude-tag-2026-10-21"`

  - `"admin-ip-allowlist-2026-10-22"`

  - `"ce-claude-code-managed-settings-2026-10-06"`

  - `"ce-connectors-2026-09-16"`

  - `"ce-project-tags-2026-10-09"`

  - `"efs-2026-10-01"`

  - `"google-managed-data-controls-2026-09-01"`

  - `"mcp-client-2026-11-21"`

  - `"platform-efs-attestation-2026-11-05"`

  - `"resumption-2026-10-08"`

  - `"thinking-display-titles-2026-12-01"`

  - `"user-profiles-billing-2026-10-01"`

#### Returns

- `BetaClaudeCodeManagedSettingsConfiguration object`

  - `type: "claude_code_managed_settings_configuration"`

    Always `claude_code_managed_settings_configuration`.

    default: claude_code_managed_settings_configuration

  - `mode: BetaClaudeCodeManagedSettingsMode`

    How the organization serves managed settings. In `organization` mode, every member receives the organization settings, which are set in claude.ai. In `rbac_groups` mode, each member receives the settings of the first RBAC Group in `rbac_group_order` that they belong to. A member who belongs to none of those groups receives the default settings, or no settings if no default is set.

    - `BetaClaudeCodeManagedSettingsOrganizationMode object`

      - `type: "organization"`

        Always `organization`.

        default: organization

    - `BetaClaudeCodeManagedSettingsRBACGroupsMode object`

      - `type: "rbac_groups"`

        Always `rbac_groups`.

        default: rbac_groups

  - `mode_updated_at: string or null`

    When the mode last changed, in RFC 3339 format, or `null` if it never has.

    format: date-time

  - `rbac_group_order: array of string`

    The IDs of all RBAC Groups that have settings, including deleted groups, ordered from highest precedence to lowest.

  - `rbac_group_order_version: string`

    An opaque version identifier for `rbac_group_order` that changes whenever the order changes. Send it back when you submit a new order.
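
The way `mode` and `rbac_group_order` select a member's settings can be sketched as a local model. The function `resolve_settings_source`, its arguments, and the group IDs are hypothetical, and the sketch is not the server's implementation.

```bash
# Hypothetical local model: print which settings a member receives.
# Usage: resolve_settings_source MODE HAS_DEFAULT "ORDERED_IDS" "MEMBER_IDS"
# Both ID lists are space-separated.
resolve_settings_source() {
  local mode=$1 has_default=$2 order=$3 member_groups=$4 group

  if [[ $mode == organization ]]; then
    echo organization
    return
  fi

  # rbac_groups mode: the first matching group in precedence order wins.
  for group in $order; do
    if [[ " $member_groups " == *" $group "* ]]; then
      echo "$group"
      return
    fi
  done

  # No matching group: the default settings, never the organization settings.
  if [[ $has_default == true ]]; then echo default; else echo none; fi
}

resolve_settings_source rbac_groups true 'group_a group_b' 'group_b group_a'  # group_a
resolve_settings_source rbac_groups false 'group_a group_b' 'group_c'         # none
```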

#### Example

```bash
curl https://api.anthropic.com/v1/organizations/claude_code/managed_settings/configuration \
    -H 'anthropic-version: 2026-10-21' \
    -H 'anthropic-beta: ce-claude-code-managed-settings-2026-10-06' \
    -H "Authorization: Bearer $ANTHROPIC_API_KEY"
```

##### Response (200)

```json
{
  "mode": {
    "type": "organization"
  },
  "mode_updated_at": "2019-12-27T18:11:19.117Z",
  "rbac_group_order": [
    "rbac_group_012rppKaSVsmTo6NqRDXQXNF"
  ],
  "rbac_group_order_version": "rbac_group_order_version",
  "type": "claude_code_managed_settings_configuration"
}
```

### Update Claude Code Managed Settings Configuration

**POST** `/v1/organizations/claude_code/managed_settings/configuration`

Change the organization's Claude Code managed settings mode, the RBAC Group order, or both, in one atomic write.

To change the order, send `rbac_group_order` with the `rbac_group_order_version` from the read that your change is based on. If the order has changed since that read, the request returns `409`; read the configuration again and retry. To switch modes only if the order has not changed, send the current `rbac_group_order` and `rbac_group_order_version` with the new `mode`.
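
This read, modify, and retry cycle is a form of optimistic concurrency control. The sketch below moves one group to the highest precedence. The function name and the three-attempt limit are hypothetical, and it assumes the target group is already in the order and that the IDs and version contain no characters that need JSON escaping.

```bash
# Hypothetical helper: give one RBAC Group the highest precedence.
# Usage: move_group_to_front RBAC_GROUP_ID
move_group_to_front() {
  local target=$1 config order version id new_order status
  local url='https://api.anthropic.com/v1/organizations/claude_code/managed_settings/configuration'
  local headers=(
    -H 'anthropic-version: 2026-10-21'
    -H 'anthropic-beta: ce-claude-code-managed-settings-2026-10-06'
    -H "Authorization: Bearer $ANTHROPIC_API_KEY"
  )
  # Assumption: IDs and the version contain no JSON escape sequences.
  local order_re='"rbac_group_order"[[:space:]]*:[[:space:]]*\[([^]]*)\]'
  local version_re='"rbac_group_order_version"[[:space:]]*:[[:space:]]*"([^"]*)"'

  for _ in 1 2 3; do  # assumption: three attempts
    config=$(curl --silent --show-error --fail "$url" "${headers[@]}") || return 1
    [[ $config =~ $order_re ]] || return 1
    order=$(tr '",' '  ' <<<"${BASH_REMATCH[1]}")  # whitespace-separated IDs
    [[ $config =~ $version_re ]] || return 1
    version=${BASH_REMATCH[1]}

    # Rebuild the order from the fresh read, with the target first.
    new_order="\"$target\""
    for id in $order; do
      [[ $id == "$target" ]] || new_order+=", \"$id\""
    done

    status=$(curl --silent --show-error --output /dev/null --write-out '%{http_code}' \
        "$url" "${headers[@]}" -H 'Content-Type: application/json' \
        -d "{\"rbac_group_order\": [$new_order], \"rbac_group_order_version\": \"$version\"}") || return 1

    case $status in
      2??) return 0 ;;
      409) continue ;;  # the order changed since the read; start over
      *) return 1 ;;
    esac
  done
  return 1
}
```

The new order is rebuilt from a fresh read on every attempt, so a concurrent change to the other groups is preserved rather than overwritten.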

If you switch to `rbac_groups` mode when there are no RBAC Group settings and no default settings, the same write copies the organization settings into a new default, so members keep the settings they had. The copy does not follow later changes to the organization settings. If the organization settings cannot be copied, the request returns `400` and changes nothing. If they cannot be read, are over 1 MiB, or are not valid, set the default settings first to avoid the copy.

After a switch to `rbac_groups` mode, a member who belongs to no listed RBAC Group does not receive the organization settings. That member receives the default settings, or no settings if no default is set.
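
A guarded mode switch might look like the following sketch, which sends back the order and version from a configuration you have already read. The function name and its messages are hypothetical, and it assumes the IDs and version contain no JSON escape sequences.

```bash
# Hypothetical helper: switch modes only if the group order is unchanged.
# Usage: switch_mode_if_order_unchanged CONFIG_JSON MODE
switch_mode_if_order_unchanged() {
  local config=$1 mode=$2 order version status
  # Assumption: IDs and the version contain no JSON escape sequences.
  local order_re='"rbac_group_order"[[:space:]]*:[[:space:]]*(\[[^]]*\])'
  local version_re='"rbac_group_order_version"[[:space:]]*:[[:space:]]*"([^"]*)"'

  [[ $config =~ $order_re ]] || return 1
  order=${BASH_REMATCH[1]}  # the JSON array, sent back as is
  [[ $config =~ $version_re ]] || return 1
  version=${BASH_REMATCH[1]}

  status=$(curl --silent --show-error --output /dev/null --write-out '%{http_code}' \
      'https://api.anthropic.com/v1/organizations/claude_code/managed_settings/configuration' \
      -H 'Content-Type: application/json' \
      -H 'anthropic-version: 2026-10-21' \
      -H 'anthropic-beta: ce-claude-code-managed-settings-2026-10-06' \
      -H "Authorization: Bearer $ANTHROPIC_API_KEY" \
      -d "{\"mode\": {\"type\": \"$mode\"}, \"rbac_group_order\": $order, \"rbac_group_order_version\": \"$version\"}") || return 1

  case $status in
    2??) echo 'switched' ;;
    409) echo 'order changed; review it before retrying'; return 1 ;;
    # A 400 here can mean the organization settings could not be copied.
    *) echo "failed with status $status"; return 1 ;;
  esac
}
```

The function does not retry on `409`, because the purpose of the guard is to let you review the new order before switching.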

**Accepted credentials:** an organization-level Admin API key with the `write:claude_code_managed_settings` scope.

Every request must include the beta header `anthropic-beta: ce-claude-code-managed-settings-2026-10-06`. A request without it, or from an organization not enabled for this beta, returns `404`. The Claude Code Managed Settings API is in beta and is available to Claude Enterprise organizations only.

A write that returns `503` may still have been applied. It is safe to retry.

#### Headers

- `"anthropic-version": optional string`

  The version of the Claude API you want to use.

  Read more about versioning and our version history [here](https://platform.claude.com/docs/en/api/versioning?sdk=http).

- `"anthropic-beta": array of AnthropicBeta`

  This endpoint is in beta: requests must send `ce-claude-code-managed-settings-2026-10-06` in this header.

  - `string`

  - `"computer-use-2024-10-22"`

  - `"computer-use-2025-01-24"`

  - `"output-128k-2025-02-19"`

  - `"mcp-client-2025-04-04"`

  - `"mcp-client-2025-11-20"`

  - `"dev-full-thinking-2025-05-14"`

  - `"interleaved-thinking-2025-05-14"`

  - `"code-execution-2025-05-22"`

  - `"context-1m-2025-08-07"`

  - `"context-management-2025-06-27"`

  - `"model-context-window-exceeded-2025-08-26"`

  - `"fast-mode-2026-02-01"`

  - `"output-300k-2026-03-24"`

  - `"user-profiles-2026-03-24"`

  - `"user-profiles-2026-08-18"`

  - `"user-profiles-2026-09-04"`

  - `"advisor-tool-2026-03-01"`

  - `"managed-agents-2026-04-01"`

  - `"dreaming-2026-04-21"`

  - `"thinking-token-count-2026-05-13"`

  - `"server-side-fallback-2026-06-01"`

  - `"server-side-fallback-2026-07-01"`

  - `"fallback-credit-2026-06-01"`

  - `"fallback-credit-2026-07-01"`

  - `"agent-memory-2026-07-22"`

  - `"mid-conversation-tool-changes-2026-07-01"`

  - `"compact-2026-01-12"`

  - `"computer-use-2025-11-24"`

  - `"mcp-tunnels-2026-06-22"`

  - `"structured-outputs-2025-11-13"`

  - `"task-budgets-2026-03-13"`

  - `"thinking-display-updates-2026-08-18"`

  - `"mid-conversation-output-config-2026-07-01"`

  - `"thinking-binding-controls-2026-08-01"`

  - `"mid-conversation-system-clear-at-2026-08-21"`

  - `"compact-2026-09-04"`

  - `"inline-tools-2026-09-15"`

  - `"mcp-client-2026-09-15"`

  - `"ce-plugins-2026-09-01"`

  - `"spend-limit-reads-2026-09-26"`

  - `"telemetry-destinations-2026-08-11"`

  - `"webhooks-2026-10-07"`

  - `"admin-user-sign-out-2026-10-08"`

  - `"message-threads-2026-08-12"`

  - `"analytics-usage-cost-2026-08-24"`

  - `"experimental-claude-tag-2026-10-21"`

  - `"admin-ip-allowlist-2026-10-22"`

  - `"ce-claude-code-managed-settings-2026-10-06"`

  - `"ce-connectors-2026-09-16"`

  - `"ce-project-tags-2026-10-09"`

  - `"efs-2026-10-01"`

  - `"google-managed-data-controls-2026-09-01"`

  - `"mcp-client-2026-11-21"`

  - `"platform-efs-attestation-2026-11-05"`

  - `"resumption-2026-10-08"`

  - `"thinking-display-titles-2026-12-01"`

  - `"user-profiles-billing-2026-10-01"`

#### Body parameters

- `mode: optional BetaClaudeCodeManagedSettingsModeParam`

  The new mode, as an object such as `{"type": "rbac_groups"}`.

  - `BetaClaudeCodeManagedSettingsOrganizationModeParam object`

    - `type: "organization"`

  - `BetaClaudeCodeManagedSettingsRBACGroupsModeParam object`

    - `type: "rbac_groups"`

- `rbac_group_order: optional array of string`

  Every RBAC Group that has settings, each listed once, in the new order, highest precedence first. Requires `rbac_group_order_version`.

- `rbac_group_order_version: optional string`

  The `rbac_group_order_version` from the read this change is based on. Requires `rbac_group_order`.
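
Sending all three parameters together makes a mode switch conditional on an unchanged order. A sketch of that body, assuming at least one group ID and values that need no JSON escaping; `guarded_switch_body` and the `example_version` value are hypothetical.

```bash
# Hypothetical helper: body for a mode switch that fails with 409
# if the order has changed since it was read.
# Usage: guarded_switch_body MODE VERSION CURRENT_GROUP_ID...
# Assumption: at least one ID, and no value needs JSON escaping.
guarded_switch_body() {
  local mode="$1" version="$2"
  shift 2
  local ids
  ids=$(printf '"%s",' "$@")  # the current order, unchanged
  printf '{"mode":{"type":"%s"},"rbac_group_order":[%s],"rbac_group_order_version":"%s"}\n' \
    "$mode" "${ids%,}" "$version"
}

# example_version is a placeholder for the value from your last read.
guarded_switch_body rbac_groups example_version rbac_group_012rppKaSVsmTo6NqRDXQXNF
```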

#### Returns

- `BetaClaudeCodeManagedSettingsConfiguration object`

  - `type: "claude_code_managed_settings_configuration"`

    Always `claude_code_managed_settings_configuration`.

    default: claude_code_managed_settings_configuration

  - `mode: BetaClaudeCodeManagedSettingsMode`

    How the organization serves managed settings. In `organization` mode every member receives the organization settings, which are set in claude.ai. In `rbac_groups` mode each member receives the settings of the first RBAC Group in `rbac_group_order` that they belong to. A member in none of them receives the default settings, or no settings if no default is set.

    - `BetaClaudeCodeManagedSettingsOrganizationMode object`

      - `type: "organization"`

        Always `organization`.

        default: organization

    - `BetaClaudeCodeManagedSettingsRBACGroupsMode object`

      - `type: "rbac_groups"`

        Always `rbac_groups`.

        default: rbac_groups

  - `mode_updated_at: string or null`

    When the mode last changed, in RFC 3339 format, or `null` if it never has.

    format: date-time

  - `rbac_group_order: array of string`

    The ID of every RBAC Group with settings, deleted groups included, highest precedence first.

  - `rbac_group_order_version: string`

    An opaque version of `rbac_group_order`, which changes whenever the order does. Send it back with a new order.
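
The way `mode` and `rbac_group_order` decide which settings a member receives can be sketched as a first-match lookup. This models the documented rules rather than the server's implementation; the function, its space-separated list arguments, and the group IDs are hypothetical.

```bash
# Hypothetical model of the precedence rules.
# Usage: resolve_settings MODE "ORDER" "MEMBER_GROUPS" DEFAULT_SET(yes|no)
# Assumption: lists are space-separated group IDs.
resolve_settings() {
  local mode="$1" order="$2" member_groups="$3" default_set="$4" group
  if [ "$mode" = organization ]; then
    echo organization
    return 0
  fi
  # Walk the order from highest precedence; the first match wins.
  for group in $order; do
    case " $member_groups " in
      *" $group "*) echo "$group"; return 0 ;;
    esac
  done
  if [ "$default_set" = yes ]; then echo default; else echo none; fi
}

# A member of both groups gets the earlier one in the order.
resolve_settings rbac_groups 'rbac_group_a rbac_group_b' \
  'rbac_group_b rbac_group_a' yes  # prints "rbac_group_a"
```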

#### Errors

Any method can also return the general [HTTP errors](https://platform.claude.com/docs/en/api/errors?sdk=http).

Each code below is the value of `error.details.error_code` in the response body.

- `cmek_key_disabled` (HTTP status 400)

  The workspace's customer-managed encryption key is disabled or revoked. Re-enable the key, then retry.

- `request_body_timeout` (HTTP status 400)

  The request body did not finish arriving in time, so nothing was done. Send a smaller body, or send it over a faster connection.

- `settings_document_limit_exceeded` (HTTP status 400)

  The organization has reached its limit of settings documents, counting unused ones. An owner can remove unused documents in claude.ai. Deleting a group's settings or clearing the default settings also frees a document, if nothing else uses it. None of these works once the organization has also reached its settings history limit.

- `settings_history_limit_exceeded` (HTTP status 400)

  The organization has reached its settings history limit, a cap on stored versions of its settings documents. Nothing in the API or claude.ai lowers the count, so contact support. Creating or deleting group settings, creating or clearing the default settings, and reordering are refused. Changing the mode still works, unless it would copy the organization settings into a new default.

- `sandbox_egress_restricted` (HTTP status 403)

  The request came from a Claude sandbox with restricted network access, which is not allowed to make this request. Send it from outside the sandbox, or from a sandbox with unrestricted network access.
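
Several of these codes share HTTP status 400, so a client likely needs to branch on `error.details.error_code` rather than on the status. A rough sketch, assuming `error_code` appears once in the body; `next_step` is a hypothetical name, and a real JSON parser is safer than the `sed` match used here.

```bash
# Hypothetical helper: map an error response body to a suggested action.
# Assumption: "error_code" appears once, as a plain string.
next_step() {
  local code
  code=$(printf '%s\n' "$1" | sed -n 's/.*"error_code": *"\([^"]*\)".*/\1/p')
  case $code in
    cmek_key_disabled)                echo 're-enable the key, then retry' ;;
    request_body_timeout)             echo 'send a smaller body or use a faster connection' ;;
    settings_document_limit_exceeded) echo 'free a settings document' ;;
    settings_history_limit_exceeded)  echo 'contact support' ;;
    sandbox_egress_restricted)        echo 'send from outside the restricted sandbox' ;;
    *)                                echo 'see the general HTTP errors' ;;
  esac
}

# Trimmed sample body: only the documented path is shown.
next_step '{"error": {"details": {"error_code": "cmek_key_disabled"}}}'
```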

#### Example

```bash
curl https://api.anthropic.com/v1/organizations/claude_code/managed_settings/configuration \
    -H 'Content-Type: application/json' \
    -H 'anthropic-version: 2026-10-21' \
    -H 'anthropic-beta: ce-claude-code-managed-settings-2026-10-06' \
    -H "Authorization: Bearer $ANTHROPIC_API_KEY" \
    -d '{}'
```

##### Response (200)

```json
{
  "mode": {
    "type": "organization"
  },
  "mode_updated_at": "2019-12-27T18:11:19.117Z",
  "rbac_group_order": [
    "rbac_group_012rppKaSVsmTo6NqRDXQXNF"
  ],
  "rbac_group_order_version": "rbac_group_order_version",
  "type": "claude_code_managed_settings_configuration"
}
```

## Organization › Claude Code › Managed Settings › RBAC Groups

### List RBAC Group Claude Code Managed Settings

**GET** `/v1/organizations/claude_code/managed_settings/rbac_groups`

List the RBAC Groups that have Claude Code managed settings, highest precedence first.

Each entry gives the group's status and timestamps, not its settings. The list includes deleted groups that still have settings, and leaves out the default settings. If the order changes between pages, the request returns `409`: list again from the first page.
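
A minimal sketch of paging through the list and starting over on `409`. The function name and the cap of three restarts are assumptions, and the `grep` and `sed` matching stands in for a proper JSON parser.

```bash
# Hypothetical helper: print every rbac_group_id, highest precedence first.
# Assumptions: at most three restarts; values contain no escaped quotes.
list_group_ids() {
  local page='' ids='' restarts=0 response status body id
  while :; do
    # -G sends the data as query parameters; -w appends the status line.
    response=$(curl -sS -G -w '\n%{http_code}' \
      https://api.anthropic.com/v1/organizations/claude_code/managed_settings/rbac_groups \
      --data-urlencode 'limit=100' \
      ${page:+--data-urlencode "page=$page"} \
      -H 'anthropic-version: 2026-10-21' \
      -H 'anthropic-beta: ce-claude-code-managed-settings-2026-10-06' \
      -H "Authorization: Bearer $ANTHROPIC_API_KEY")
    status=$(printf '%s\n' "$response" | tail -n 1)
    body=$(printf '%s\n' "$response" | sed '$d')

    if [ "$status" = 409 ] && [ "$restarts" -lt 3 ]; then
      # The order changed: discard partial results and start over.
      page=''
      ids=''
      restarts=$((restarts + 1))
      continue
    elif [ "$status" != 200 ]; then
      echo "unexpected status $status" >&2
      return 1
    fi

    ids="$ids $(printf '%s\n' "$body" |
      grep -o '"rbac_group_id": *"[^"]*"' | cut -d'"' -f4)"
    # A null next_page does not match, which leaves page empty.
    page=$(printf '%s\n' "$body" | sed -n 's/.*"next_page": *"\([^"]*\)".*/\1/p')
    if [ -z "$page" ]; then break; fi
  done
  for id in $ids; do echo "$id"; done
}
```

Results are buffered until the last page so that a restart never prints a mix of two different orders.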

**Accepted credentials:** an organization-level Admin API key with the `read:claude_code_managed_settings` scope.

Every request must include the beta header `anthropic-beta: ce-claude-code-managed-settings-2026-10-06`. A request without it, or from an organization not enabled for this beta, returns `404`. The Claude Code Managed Settings API is in beta and is available to Claude Enterprise organizations only.

#### Query parameters

- `limit: optional number`

  Number of items to return per page.

  Defaults to `20`. Ranges from `1` to `100`.

  minimum: 1, maximum: 100

- `page: optional string`

  Optionally set to the `next_page` token from the previous response.

#### Headers

- `"anthropic-version": optional string`

  The version of the Claude API you want to use.

  Read more about versioning and our version history [here](https://platform.claude.com/docs/en/api/versioning?sdk=http).

- `"anthropic-beta": array of AnthropicBeta`

  This endpoint is in beta: requests must send `ce-claude-code-managed-settings-2026-10-06` in this header.

  - `string`

  - `"computer-use-2024-10-22"`

  - `"computer-use-2025-01-24"`

  - `"output-128k-2025-02-19"`

  - `"mcp-client-2025-04-04"`

  - `"mcp-client-2025-11-20"`

  - `"dev-full-thinking-2025-05-14"`

  - `"interleaved-thinking-2025-05-14"`

  - `"code-execution-2025-05-22"`

  - `"context-1m-2025-08-07"`

  - `"context-management-2025-06-27"`

  - `"model-context-window-exceeded-2025-08-26"`

  - `"fast-mode-2026-02-01"`

  - `"output-300k-2026-03-24"`

  - `"user-profiles-2026-03-24"`

  - `"user-profiles-2026-08-18"`

  - `"user-profiles-2026-09-04"`

  - `"advisor-tool-2026-03-01"`

  - `"managed-agents-2026-04-01"`

  - `"dreaming-2026-04-21"`

  - `"thinking-token-count-2026-05-13"`

  - `"server-side-fallback-2026-06-01"`

  - `"server-side-fallback-2026-07-01"`

  - `"fallback-credit-2026-06-01"`

  - `"fallback-credit-2026-07-01"`

  - `"agent-memory-2026-07-22"`

  - `"mid-conversation-tool-changes-2026-07-01"`

  - `"compact-2026-01-12"`

  - `"computer-use-2025-11-24"`

  - `"mcp-tunnels-2026-06-22"`

  - `"structured-outputs-2025-11-13"`

  - `"task-budgets-2026-03-13"`

  - `"thinking-display-updates-2026-08-18"`

  - `"mid-conversation-output-config-2026-07-01"`

  - `"thinking-binding-controls-2026-08-01"`

  - `"mid-conversation-system-clear-at-2026-08-21"`

  - `"compact-2026-09-04"`

  - `"inline-tools-2026-09-15"`

  - `"mcp-client-2026-09-15"`

  - `"ce-plugins-2026-09-01"`

  - `"spend-limit-reads-2026-09-26"`

  - `"telemetry-destinations-2026-08-11"`

  - `"webhooks-2026-10-07"`

  - `"admin-user-sign-out-2026-10-08"`

  - `"message-threads-2026-08-12"`

  - `"analytics-usage-cost-2026-08-24"`

  - `"experimental-claude-tag-2026-10-21"`

  - `"admin-ip-allowlist-2026-10-22"`

  - `"ce-claude-code-managed-settings-2026-10-06"`

  - `"ce-connectors-2026-09-16"`

  - `"ce-project-tags-2026-10-09"`

  - `"efs-2026-10-01"`

  - `"google-managed-data-controls-2026-09-01"`

  - `"mcp-client-2026-11-21"`

  - `"platform-efs-attestation-2026-11-05"`

  - `"resumption-2026-10-08"`

  - `"thinking-display-titles-2026-12-01"`

  - `"user-profiles-billing-2026-10-01"`

#### Returns

- `data: array of BetaClaudeCodeRBACGroupManagedSettingsSummary`

  The RBAC Groups with settings on this page, highest precedence first.

  - `type: "claude_code_rbac_group_managed_settings_summary"`

    Always `claude_code_rbac_group_managed_settings_summary`.

    default: claude_code_rbac_group_managed_settings_summary

  - `created_at: string`

    When the settings document this group uses was first stored, in RFC 3339 format. This can be earlier than when the group got its settings, and it changes if the group gets a different document.

    format: date-time

  - `rbac_group_id: string`

    The RBAC Group's ID, prefixed `rbac_group_`.

  - `rbac_group_status: BetaClaudeCodeRBACGroupStatus`

    Whether the group is still one of the organization's RBAC Groups. Its `type` is `active` if it is, `deleted` if it is not, and `unknown` if that cannot be checked right now. A deleted group's settings stay in `rbac_group_order` but match no member.

    - `BetaClaudeCodeRBACGroupStatusActive object`

      - `type: "active"`

        Always `active`.

        default: active

    - `BetaClaudeCodeRBACGroupStatusDeleted object`

      - `type: "deleted"`

        Always `deleted`.

        default: deleted

    - `BetaClaudeCodeRBACGroupStatusUnknown object`

      - `type: "unknown"`

        Always `unknown`.

        default: unknown

  - `updated_at: string`

    When this group's settings or its position in the order last changed, in RFC 3339 format. Its position changes whenever the number of groups ahead of it changes.

    format: date-time

- `next_page: string or null`

  Token to pass as `page` in the next request to retrieve the next page of data.
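
Because a group's position is the number of groups ahead of it, a change to one group can move `updated_at` on others. This sketch compares two orders to show which groups moved; both helpers and the single-letter IDs are hypothetical.

```bash
# Hypothetical helper: number of groups ahead of TARGET; fails if absent.
# Usage: groups_ahead TARGET ID...
groups_ahead() {
  local target="$1" n=0 id
  shift
  for id in "$@"; do
    if [ "$id" = "$target" ]; then echo "$n"; return 0; fi
    n=$((n + 1))
  done
  return 1
}

# Hypothetical helper: groups in both orders whose position differs.
# Usage: moved_groups "OLD ORDER" "NEW ORDER" (space-separated IDs)
moved_groups() {
  local id before after
  for id in $2; do
    before=$(groups_ahead "$id" $1) || continue  # skip newly added groups
    after=$(groups_ahead "$id" $2)
    if [ "$before" != "$after" ]; then echo "$id"; fi
  done
}

moved_groups 'a b c' 'b a c'  # b and a swap; c keeps its position
moved_groups 'a b c' 'b c'    # removing a moves both b and c
```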

#### Example

```bash
curl https://api.anthropic.com/v1/organizations/claude_code/managed_settings/rbac_groups \
    -H 'anthropic-version: 2026-10-21' \
    -H 'anthropic-beta: ce-claude-code-managed-settings-2026-10-06' \
    -H "Authorization: Bearer $ANTHROPIC_API_KEY"
```

##### Response (200)

```json
{
  "data": [
    {
      "created_at": "2019-12-27T18:11:19.117Z",
      "rbac_group_id": "rbac_group_012rppKaSVsmTo6NqRDXQXNF",
      "rbac_group_status": {
        "type": "active"
      },
      "type": "claude_code_rbac_group_managed_settings_summary",
      "updated_at": "2019-12-27T18:11:19.117Z"
    }
  ],
  "next_page": "next_page"
}
```

### Get RBAC Group Claude Code Managed Settings

**GET** `/v1/organizations/claude_code/managed_settings/rbac_groups/{rbac_group_id}`

Retrieve an RBAC Group's Claude Code managed settings.

**Accepted credentials:** an organization-level Admin API key with the `read:claude_code_managed_settings` scope.

Every request must include the beta header `anthropic-beta: ce-claude-code-managed-settings-2026-10-06`. A request without it, or from an organization not enabled for this beta, returns `404`. The Claude Code Managed Settings API is in beta and is available to Claude Enterprise organizations only.

#### Path parameters

- `rbac_group_id: string`

  The RBAC Group's ID, prefixed `rbac_group_`.

#### Headers

- `"anthropic-version": optional string`

  The version of the Claude API you want to use.

  Read more about versioning and our version history [here](https://platform.claude.com/docs/en/api/versioning?sdk=http).

- `"anthropic-beta": array of AnthropicBeta`

  This endpoint is in beta: requests must send `ce-claude-code-managed-settings-2026-10-06` in this header.

  - `string`

  - `"computer-use-2024-10-22"`

  - `"computer-use-2025-01-24"`

  - `"output-128k-2025-02-19"`

  - `"mcp-client-2025-04-04"`

  - `"mcp-client-2025-11-20"`

  - `"dev-full-thinking-2025-05-14"`

  - `"interleaved-thinking-2025-05-14"`

  - `"code-execution-2025-05-22"`

  - `"context-1m-2025-08-07"`

  - `"context-management-2025-06-27"`

  - `"model-context-window-exceeded-2025-08-26"`

  - `"fast-mode-2026-02-01"`

  - `"output-300k-2026-03-24"`

  - `"user-profiles-2026-03-24"`

  - `"user-profiles-2026-08-18"`

  - `"user-profiles-2026-09-04"`

  - `"advisor-tool-2026-03-01"`

  - `"managed-agents-2026-04-01"`

  - `"dreaming-2026-04-21"`

  - `"thinking-token-count-2026-05-13"`

  - `"server-side-fallback-2026-06-01"`

  - `"server-side-fallback-2026-07-01"`

  - `"fallback-credit-2026-06-01"`

  - `"fallback-credit-2026-07-01"`

  - `"agent-memory-2026-07-22"`

  - `"mid-conversation-tool-changes-2026-07-01"`

  - `"compact-2026-01-12"`

  - `"computer-use-2025-11-24"`

  - `"mcp-tunnels-2026-06-22"`

  - `"structured-outputs-2025-11-13"`

  - `"task-budgets-2026-03-13"`

  - `"thinking-display-updates-2026-08-18"`

  - `"mid-conversation-output-config-2026-07-01"`

  - `"thinking-binding-controls-2026-08-01"`

  - `"mid-conversation-system-clear-at-2026-08-21"`

  - `"compact-2026-09-04"`

  - `"inline-tools-2026-09-15"`

  - `"mcp-client-2026-09-15"`

  - `"ce-plugins-2026-09-01"`

  - `"spend-limit-reads-2026-09-26"`

  - `"telemetry-destinations-2026-08-11"`

  - `"webhooks-2026-10-07"`

  - `"admin-user-sign-out-2026-10-08"`

  - `"message-threads-2026-08-12"`

  - `"analytics-usage-cost-2026-08-24"`

  - `"experimental-claude-tag-2026-10-21"`

  - `"admin-ip-allowlist-2026-10-22"`

  - `"ce-claude-code-managed-settings-2026-10-06"`

  - `"ce-connectors-2026-09-16"`

  - `"ce-project-tags-2026-10-09"`

  - `"efs-2026-10-01"`

  - `"google-managed-data-controls-2026-09-01"`

  - `"mcp-client-2026-11-21"`

  - `"platform-efs-attestation-2026-11-05"`

  - `"resumption-2026-10-08"`

  - `"thinking-display-titles-2026-12-01"`

  - `"user-profiles-billing-2026-10-01"`

#### Returns

- `BetaClaudeCodeRBACGroupManagedSettings object`

  - `type: "claude_code_rbac_group_managed_settings"`

    Always `claude_code_rbac_group_managed_settings`.

    default: claude_code_rbac_group_managed_settings

  - `created_at: string`

    When the settings document this group uses was first stored, in RFC 3339 format. This can be earlier than when the group got its settings, and it changes if the group gets a different document.

    format: date-time

  - `rbac_group_id: string`

    The RBAC Group's ID, prefixed `rbac_group_`.

  - `rbac_group_status: BetaClaudeCodeRBACGroupStatus`

    Whether the group is still one of the organization's RBAC Groups. Its `type` is `active` if it is, `deleted` if it is not, and `unknown` if that cannot be checked right now. A deleted group's settings stay in `rbac_group_order` but match no member.

    - `BetaClaudeCodeRBACGroupStatusActive object`

      - `type: "active"`

        Always `active`.

        default: active

    - `BetaClaudeCodeRBACGroupStatusDeleted object`

      - `type: "deleted"`

        Always `deleted`.

        default: deleted

    - `BetaClaudeCodeRBACGroupStatusUnknown object`

      - `type: "unknown"`

        Always `unknown`.

        default: unknown

  - `settings: map[unknown] or null`

    The group's settings document, or `null` if it can no longer be read. Replace the document to make the settings readable again.

  - `updated_at: string`

    When this group's settings or its position in the order last changed, in RFC 3339 format. Its position changes whenever the number of groups ahead of it changes.

    format: date-time

#### Errors

Any method can also return the general [HTTP errors](https://platform.claude.com/docs/en/api/errors?sdk=http).

Each code below is the value of `error.details.error_code` in the response body.

- `cmek_feature_unsupported` (HTTP status 400)

  This stored settings document currently cannot be read or replaced. Contact support, or, if you no longer need these settings, delete the group's settings or clear the default.

- `cmek_key_disabled` (HTTP status 400)

  The workspace's customer-managed encryption key is disabled or revoked. Re-enable the key, then retry.

- `rbac_group_managed_settings_not_found` (HTTP status 404)

  This RBAC Group has no Claude Code managed settings.

#### Example

```bash
curl https://api.anthropic.com/v1/organizations/claude_code/managed_settings/rbac_groups/$RBAC_GROUP_ID \
    -H 'anthropic-version: 2026-10-21' \
    -H 'anthropic-beta: ce-claude-code-managed-settings-2026-10-06' \
    -H "Authorization: Bearer $ANTHROPIC_API_KEY"
```

##### Response (200)

```json
{
  "created_at": "2019-12-27T18:11:19.117Z",
  "rbac_group_id": "rbac_group_012rppKaSVsmTo6NqRDXQXNF",
  "rbac_group_status": {
    "type": "active"
  },
  "settings": {
    "foo": "bar"
  },
  "type": "claude_code_rbac_group_managed_settings",
  "updated_at": "2019-12-27T18:11:19.117Z"
}
```

### Set RBAC Group Claude Code Managed Settings

**POST** `/v1/organizations/claude_code/managed_settings/rbac_groups/{rbac_group_id}`

Create or replace an RBAC Group's Claude Code managed settings.

A group that gets settings for the first time joins the end of `rbac_group_order`; a group that already has settings keeps its place. Until the group is moved up, members who also belong to an earlier group keep the earlier group's settings.

In `organization` mode, a write changes no member's settings until the organization switches to `rbac_groups` mode. Once any group has settings, that switch no longer copies the organization settings into the default settings. Members who belong to no RBAC Group in `rbac_group_order` then receive no settings unless you set the default settings before the switch.
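
Moving a group up means sending a complete new order, with every group that has settings listed once. A small sketch of computing one that puts the group first, assuming the group is already in the current order; `move_to_front` and the IDs are hypothetical.

```bash
# Hypothetical helper: print the order with TARGET first, one ID per line.
# Usage: move_to_front TARGET CURRENT_ID...
# Assumption: TARGET is already one of the current IDs.
move_to_front() {
  local target="$1" id
  shift
  echo "$target"
  # Keep every other group, in its existing relative order.
  for id in "$@"; do
    if [ "$id" != "$target" ]; then echo "$id"; fi
  done
}

move_to_front rbac_group_c rbac_group_a rbac_group_b rbac_group_c
```

The result would go in `rbac_group_order` on the configuration endpoint, together with the `rbac_group_order_version` from the read that produced the current IDs.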

Get the group's ID from the RBAC Groups API. A single key can hold both the `read:rbac_groups` and `write:claude_code_managed_settings` scopes.

**Accepted credentials:** an organization-level Admin API key with the `write:claude_code_managed_settings` scope.

Every request must include the beta header `anthropic-beta: ce-claude-code-managed-settings-2026-10-06`. A request without it, or from an organization not enabled for this beta, returns `404`. The Claude Code Managed Settings API is in beta and is available to Claude Enterprise organizations only.

A write that returns `503` may still have been applied. Retrying it is safe.

#### Path parameters

- `rbac_group_id: string`

  The RBAC Group's ID, prefixed `rbac_group_`.

#### Headers

- `"anthropic-version": optional string`

  The version of the Claude API you want to use.

  Read more about versioning and our version history [here](https://platform.claude.com/docs/en/api/versioning?sdk=http).

- `"anthropic-beta": array of AnthropicBeta`

  This endpoint is in beta: requests must send `ce-claude-code-managed-settings-2026-10-06` in this header.

  - `string`

  - `"computer-use-2024-10-22"`

  - `"computer-use-2025-01-24"`

  - `"output-128k-2025-02-19"`

  - `"mcp-client-2025-04-04"`

  - `"mcp-client-2025-11-20"`

  - `"dev-full-thinking-2025-05-14"`

  - `"interleaved-thinking-2025-05-14"`

  - `"code-execution-2025-05-22"`

  - `"context-1m-2025-08-07"`

  - `"context-management-2025-06-27"`

  - `"model-context-window-exceeded-2025-08-26"`

  - `"fast-mode-2026-02-01"`

  - `"output-300k-2026-03-24"`

  - `"user-profiles-2026-03-24"`

  - `"user-profiles-2026-08-18"`

  - `"user-profiles-2026-09-04"`

  - `"advisor-tool-2026-03-01"`

  - `"managed-agents-2026-04-01"`

  - `"dreaming-2026-04-21"`

  - `"thinking-token-count-2026-05-13"`

  - `"server-side-fallback-2026-06-01"`

  - `"server-side-fallback-2026-07-01"`

  - `"fallback-credit-2026-06-01"`

  - `"fallback-credit-2026-07-01"`

  - `"agent-memory-2026-07-22"`

  - `"mid-conversation-tool-changes-2026-07-01"`

  - `"compact-2026-01-12"`

  - `"computer-use-2025-11-24"`

  - `"mcp-tunnels-2026-06-22"`

  - `"structured-outputs-2025-11-13"`

  - `"task-budgets-2026-03-13"`

  - `"thinking-display-updates-2026-08-18"`

  - `"mid-conversation-output-config-2026-07-01"`

  - `"thinking-binding-controls-2026-08-01"`

  - `"mid-conversation-system-clear-at-2026-08-21"`

  - `"compact-2026-09-04"`

  - `"inline-tools-2026-09-15"`

  - `"mcp-client-2026-09-15"`

  - `"ce-plugins-2026-09-01"`

  - `"spend-limit-reads-2026-09-26"`

  - `"telemetry-destinations-2026-08-11"`

  - `"webhooks-2026-10-07"`

  - `"admin-user-sign-out-2026-10-08"`

  - `"message-threads-2026-08-12"`

  - `"analytics-usage-cost-2026-08-24"`

  - `"experimental-claude-tag-2026-10-21"`

  - `"admin-ip-allowlist-2026-10-22"`

  - `"ce-claude-code-managed-settings-2026-10-06"`

  - `"ce-connectors-2026-09-16"`

  - `"ce-project-tags-2026-10-09"`

  - `"efs-2026-10-01"`

  - `"google-managed-data-controls-2026-09-01"`

  - `"mcp-client-2026-11-21"`

  - `"platform-efs-attestation-2026-11-05"`

  - `"resumption-2026-10-08"`

  - `"thinking-display-titles-2026-12-01"`

  - `"user-profiles-billing-2026-10-01"`

#### Body parameters

- `settings: map[unknown]`

  The whole settings document, a JSON object of Claude Code managed settings. It replaces any stored document. At most 1 MiB, measured as compact JSON with non-ASCII characters written as Unicode escapes.
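
The measured size can differ from the file size: whitespace is dropped, while a character such as `é` takes 2 bytes in UTF-8 but 6 as the escape `\u00e9`. A sketch of a local pre-check, assuming `python3` is installed and that its compact ASCII serialization closely matches the server's measurement; both function names are hypothetical.

```bash
# Hypothetical helper: size of the JSON on stdin, as compact ASCII JSON.
# Assumption: python3 is available. json.dumps escapes non-ASCII by default.
settings_size() {
  python3 -c 'import json, sys
doc = json.load(sys.stdin.buffer)
print(len(json.dumps(doc, separators=(",", ":"))))'
}

# Hypothetical helper: succeed if FILE is within 1 MiB (1048576 bytes).
fits_limit() {
  local size
  size=$(settings_size < "$1") || return 1
  [ "$size" -le 1048576 ]
}
```

Pass only the settings document to the check, not the surrounding `{"settings": ...}` wrapper, and leave some margin near the limit.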

#### Returns

- `BetaClaudeCodeRBACGroupManagedSettings object`

  - `type: "claude_code_rbac_group_managed_settings"`

    Always `claude_code_rbac_group_managed_settings`.

    default: claude_code_rbac_group_managed_settings

  - `created_at: string`

    When the settings document this group uses was first stored, in RFC 3339 format. This can be earlier than when the group got its settings, and it changes if the group gets a different document.

    format: date-time

  - `rbac_group_id: string`

    The RBAC Group's ID, prefixed `rbac_group_`.

  - `rbac_group_status: BetaClaudeCodeRBACGroupStatus`

    Whether the group is still one of the organization's RBAC Groups. Its `type` is `active` if it is, `deleted` if it is not, and `unknown` if that cannot be checked right now. A deleted group's settings stay in `rbac_group_order` but match no member.

    - `BetaClaudeCodeRBACGroupStatusActive object`

      - `type: "active"`

        Always `active`.

        default: active

    - `BetaClaudeCodeRBACGroupStatusDeleted object`

      - `type: "deleted"`

        Always `deleted`.

        default: deleted

    - `BetaClaudeCodeRBACGroupStatusUnknown object`

      - `type: "unknown"`

        Always `unknown`.

        default: unknown

  - `settings: map[unknown] or null`

    The group's settings document, or `null` if it can no longer be read. Replace the document to make the settings readable again.

  - `updated_at: string`

    When this group's settings or its position in the order last changed, in RFC 3339 format. Its position changes whenever the number of groups ahead of it changes.

    format: date-time

#### Errors

Any method can also return the general [HTTP errors](https://platform.claude.com/docs/en/api/errors?sdk=http).

Each code below is the value of `error.details.error_code` in the response body.

- `cmek_feature_unsupported` (HTTP status 400)

  This stored settings document currently cannot be read or replaced. Contact support, or, if you no longer need these settings, delete the group's settings or clear the default.

- `cmek_key_disabled` (HTTP status 400)

  The workspace's customer-managed encryption key is disabled or revoked. Re-enable the key, then retry.

- `rbac_group_order_limit_exceeded` (HTTP status 400)

  The RBAC Group order already holds the maximum number of groups. Delete another group's settings first.

- `request_body_timeout` (HTTP status 400)

  The request body did not finish arriving in time, so nothing was done. Send a smaller body, or send it over a faster connection.

- `settings_document_limit_exceeded` (HTTP status 400)

  The organization has reached its limit of settings documents, counting unused ones. An owner can remove unused documents in claude.ai. Deleting a group's settings or clearing the default settings also frees a document, if nothing else uses it. None of these works once the organization has also reached its settings history limit.

- `settings_history_limit_exceeded` (HTTP status 400)

  The organization has reached its settings history limit, a cap on stored versions of its settings documents. Nothing in the API or claude.ai lowers the count, so contact support. Creating or deleting group settings, creating or clearing the default settings, and reordering are refused. Changing the mode still works, unless it would copy the organization settings into a new default.

- `sandbox_egress_restricted` (HTTP status 403)

  The request came from a Claude sandbox with restricted network access, which is not allowed to make this request. Send it from outside the sandbox, or from a sandbox with unrestricted network access.

- `rbac_group_not_found` (HTTP status 404)

  The RBAC Group is not one of the organization's groups.

#### Example

```bash
curl https://api.anthropic.com/v1/organizations/claude_code/managed_settings/rbac_groups/$RBAC_GROUP_ID \
    -H 'Content-Type: application/json' \
    -H 'anthropic-version: 2026-10-21' \
    -H 'anthropic-beta: ce-claude-code-managed-settings-2026-10-06' \
    -H "Authorization: Bearer $ANTHROPIC_API_KEY" \
    -d '{
          "settings": {
            "permissions": {
              "deny": [
                "Read(./.env)"
              ]
            }
          }
        }'
```

##### Response (200)

```json
{
  "created_at": "2019-12-27T18:11:19.117Z",
  "rbac_group_id": "rbac_group_012rppKaSVsmTo6NqRDXQXNF",
  "rbac_group_status": {
    "type": "active"
  },
  "settings": {
    "foo": "bar"
  },
  "type": "claude_code_rbac_group_managed_settings",
  "updated_at": "2019-12-27T18:11:19.117Z"
}
```

### Delete RBAC Group Claude Code Managed Settings

**DELETE** `/v1/organizations/claude_code/managed_settings/rbac_groups/{rbac_group_id}`

Delete an RBAC Group's Claude Code managed settings and remove the group from `rbac_group_order`.

Deleting the settings of a group that has none returns `404` with the error code `rbac_group_managed_settings_not_found`. If you get that code when retrying a delete that returned `503`, the settings are already gone.

**Accepted credentials:** an organization-level Admin API key with the `write:claude_code_managed_settings` scope.

Every request must include the beta header `anthropic-beta: ce-claude-code-managed-settings-2026-10-06`. A request without it, or from an organization not enabled for this beta, returns `404`. The Claude Code Managed Settings API is in beta and is available to Claude Enterprise organizations only.

A write that returns `503` may still have been applied. Retrying it is safe.
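
A minimal sketch of a delete that retries on `503` and treats a later `rbac_group_managed_settings_not_found` as success. The function name, three attempts, backoff, and output strings are assumptions for illustration.

```bash
# Hypothetical helper. Usage: delete_group_settings RBAC_GROUP_ID
# Assumption: three attempts with a short, growing pause after each 503.
delete_group_settings() {
  local saw_503=no attempt response status
  for attempt in 1 2 3; do
    response=$(curl -sS -w '\n%{http_code}' -X DELETE \
      "https://api.anthropic.com/v1/organizations/claude_code/managed_settings/rbac_groups/$1" \
      -H 'anthropic-version: 2026-10-21' \
      -H 'anthropic-beta: ce-claude-code-managed-settings-2026-10-06' \
      -H "Authorization: Bearer $ANTHROPIC_API_KEY")
    status=$(printf '%s\n' "$response" | tail -n 1)
    case $status:$response in
      200:*)
        echo deleted; return 0 ;;
      404:*'"rbac_group_managed_settings_not_found"'*)
        # After a 503 this means the settings are gone.
        if [ "$saw_503" = yes ]; then echo deleted; else echo 'no settings'; fi
        return 0 ;;
      503:*)
        saw_503=yes
        sleep "$attempt" ;;
      *)
        echo "unexpected status $status" >&2; return 1 ;;
    esac
  done
  echo 'still unavailable' >&2
  return 1
}
```

Matching the error code matters because a missing beta header also returns `404`, and that case should not be read as a successful delete.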

#### Path parameters

- `rbac_group_id: string`

  The RBAC Group's ID, prefixed `rbac_group_`.

#### Headers

- `"anthropic-version": optional string`

  The version of the Claude API you want to use.

  Read more about versioning and our version history [here](https://platform.claude.com/docs/en/api/versioning?sdk=http).

- `"anthropic-beta": array of AnthropicBeta`

  This endpoint is in beta: requests must send `ce-claude-code-managed-settings-2026-10-06` in this header.

  - `string`

  - `"computer-use-2024-10-22"`

  - `"computer-use-2025-01-24"`

  - `"output-128k-2025-02-19"`

  - `"mcp-client-2025-04-04"`

  - `"mcp-client-2025-11-20"`

  - `"dev-full-thinking-2025-05-14"`

  - `"interleaved-thinking-2025-05-14"`

  - `"code-execution-2025-05-22"`

  - `"context-1m-2025-08-07"`

  - `"context-management-2025-06-27"`

  - `"model-context-window-exceeded-2025-08-26"`

  - `"fast-mode-2026-02-01"`

  - `"output-300k-2026-03-24"`

  - `"user-profiles-2026-03-24"`

  - `"user-profiles-2026-08-18"`

  - `"user-profiles-2026-09-04"`

  - `"advisor-tool-2026-03-01"`

  - `"managed-agents-2026-04-01"`

  - `"dreaming-2026-04-21"`

  - `"thinking-token-count-2026-05-13"`

  - `"server-side-fallback-2026-06-01"`

  - `"server-side-fallback-2026-07-01"`

  - `"fallback-credit-2026-06-01"`

  - `"fallback-credit-2026-07-01"`

  - `"agent-memory-2026-07-22"`

  - `"mid-conversation-tool-changes-2026-07-01"`

  - `"compact-2026-01-12"`

  - `"computer-use-2025-11-24"`

  - `"mcp-tunnels-2026-06-22"`

  - `"structured-outputs-2025-11-13"`

  - `"task-budgets-2026-03-13"`

  - `"thinking-display-updates-2026-08-18"`

  - `"mid-conversation-output-config-2026-07-01"`

  - `"thinking-binding-controls-2026-08-01"`

  - `"mid-conversation-system-clear-at-2026-08-21"`

  - `"compact-2026-09-04"`

  - `"inline-tools-2026-09-15"`

  - `"mcp-client-2026-09-15"`

  - `"ce-plugins-2026-09-01"`

  - `"spend-limit-reads-2026-09-26"`

  - `"telemetry-destinations-2026-08-11"`

  - `"webhooks-2026-10-07"`

  - `"admin-user-sign-out-2026-10-08"`

  - `"message-threads-2026-08-12"`

  - `"analytics-usage-cost-2026-08-24"`

  - `"experimental-claude-tag-2026-10-21"`

  - `"admin-ip-allowlist-2026-10-22"`

  - `"ce-claude-code-managed-settings-2026-10-06"`

  - `"ce-connectors-2026-09-16"`

  - `"ce-project-tags-2026-10-09"`

  - `"efs-2026-10-01"`

  - `"google-managed-data-controls-2026-09-01"`

  - `"mcp-client-2026-11-21"`

  - `"platform-efs-attestation-2026-11-05"`

  - `"resumption-2026-10-08"`

  - `"thinking-display-titles-2026-12-01"`

  - `"user-profiles-billing-2026-10-01"`

#### Returns

- `BetaDeletedClaudeCodeRBACGroupManagedSettings object`

  - `type: "claude_code_rbac_group_managed_settings_deleted"`

    Always `claude_code_rbac_group_managed_settings_deleted`.

    default: claude_code_rbac_group_managed_settings_deleted

  - `rbac_group_id: string`

    The RBAC Group's ID, prefixed `rbac_group_`.

#### Errors

Any method can also return the general [HTTP errors](https://platform.claude.com/docs/en/api/errors?sdk=http).

Each code below is the value of `error.details.error_code` in the response body.

- `cmek_key_disabled` (HTTP status 400)

  The workspace's customer-managed encryption key is disabled or revoked. Re-enable the key, then retry.

- `settings_history_limit_exceeded` (HTTP status 400)

  The organization has reached its settings history limit, a cap on stored versions of its settings documents. Nothing in the API or claude.ai lowers the count, so contact support. Creating or deleting group settings, creating or clearing the default settings, and reordering are refused. Changing the mode still works, unless it would copy the organization settings into a new default.

- `sandbox_egress_restricted` (HTTP status 403)

  The request came from a Claude sandbox with restricted network access, which is not allowed to make this request. Send it from outside the sandbox, or from a sandbox with unrestricted network access.

- `rbac_group_managed_settings_not_found` (HTTP status 404)

  This RBAC Group has no Claude Code managed settings.

#### Example

```bash
curl https://api.anthropic.com/v1/organizations/claude_code/managed_settings/rbac_groups/$RBAC_GROUP_ID \
    -X DELETE \
    -H 'anthropic-version: 2026-10-21' \
    -H 'anthropic-beta: ce-claude-code-managed-settings-2026-10-06' \
    -H "Authorization: Bearer $ANTHROPIC_API_KEY"
```

##### Response (200)

```json
{
  "rbac_group_id": "rbac_group_012rppKaSVsmTo6NqRDXQXNF",
  "type": "claude_code_rbac_group_managed_settings_deleted"
}
```
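
A cleanup script often wants "the settings are already gone" to count as success. The sketch below does that by matching the `rbac_group_managed_settings_not_found` code rather than the `404` status alone, since a `404` may have other causes. The helper name `delete_group_settings` and its output strings are hypothetical, and the `grep` match is a shortcut in place of a real JSON parser.

```bash
# Hypothetical helper: delete a group's settings, treating "already gone" as success.
delete_group_settings() {
  group_id=$1
  # -w appends the HTTP status code on its own final line.
  response=$(curl -sS -X DELETE -w '\n%{http_code}' \
      -H 'anthropic-version: 2026-10-21' \
      -H 'anthropic-beta: ce-claude-code-managed-settings-2026-10-06' \
      -H "Authorization: Bearer $ANTHROPIC_API_KEY" \
      "https://api.anthropic.com/v1/organizations/claude_code/managed_settings/rbac_groups/$group_id") || return 1
  http_status=$(printf '%s\n' "$response" | tail -n 1)

  if [ "$http_status" = 200 ]; then
    echo 'deleted'
  elif [ "$http_status" = 404 ] &&
      printf '%s\n' "$response" | grep -q '"rbac_group_managed_settings_not_found"'; then
    echo 'already absent'
  else
    # Any other failure is reported as-is.
    printf '%s\n' "$response" >&2
    return 1
  fi
}
```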

## Organization › Claude Code › Managed Settings › RBAC Group Default

### Get RBAC Group Default Claude Code Managed Settings

**GET** `/v1/organizations/claude_code/managed_settings/rbac_group_default`

Retrieve the default Claude Code managed settings. In `rbac_groups` mode, members who belong to none of the RBAC Groups in `rbac_group_order` receive these settings.

**Accepted credentials:** an organization-level Admin API key with the `read:claude_code_managed_settings` scope.

Every request must include the beta header `anthropic-beta: ce-claude-code-managed-settings-2026-10-06`. A request without it, or from an organization not enabled for this beta, returns `404`. The Claude Code Managed Settings API is in beta and is available to Claude Enterprise organizations only.

#### Headers

- `"anthropic-version": optional string`

  The version of the Claude API you want to use.

  Read more about versioning and our version history [here](https://platform.claude.com/docs/en/api/versioning?sdk=http).

- `"anthropic-beta": array of AnthropicBeta`

  This endpoint is in beta: requests must send `ce-claude-code-managed-settings-2026-10-06` in this header.

  - `string`

  - `"computer-use-2024-10-22"`

  - `"computer-use-2025-01-24"`

  - `"output-128k-2025-02-19"`

  - `"mcp-client-2025-04-04"`

  - `"mcp-client-2025-11-20"`

  - `"dev-full-thinking-2025-05-14"`

  - `"interleaved-thinking-2025-05-14"`

  - `"code-execution-2025-05-22"`

  - `"context-1m-2025-08-07"`

  - `"context-management-2025-06-27"`

  - `"model-context-window-exceeded-2025-08-26"`

  - `"fast-mode-2026-02-01"`

  - `"output-300k-2026-03-24"`

  - `"user-profiles-2026-03-24"`

  - `"user-profiles-2026-08-18"`

  - `"user-profiles-2026-09-04"`

  - `"advisor-tool-2026-03-01"`

  - `"managed-agents-2026-04-01"`

  - `"dreaming-2026-04-21"`

  - `"thinking-token-count-2026-05-13"`

  - `"server-side-fallback-2026-06-01"`

  - `"server-side-fallback-2026-07-01"`

  - `"fallback-credit-2026-06-01"`

  - `"fallback-credit-2026-07-01"`

  - `"agent-memory-2026-07-22"`

  - `"mid-conversation-tool-changes-2026-07-01"`

  - `"compact-2026-01-12"`

  - `"computer-use-2025-11-24"`

  - `"mcp-tunnels-2026-06-22"`

  - `"structured-outputs-2025-11-13"`

  - `"task-budgets-2026-03-13"`

  - `"thinking-display-updates-2026-08-18"`

  - `"mid-conversation-output-config-2026-07-01"`

  - `"thinking-binding-controls-2026-08-01"`

  - `"mid-conversation-system-clear-at-2026-08-21"`

  - `"compact-2026-09-04"`

  - `"inline-tools-2026-09-15"`

  - `"mcp-client-2026-09-15"`

  - `"ce-plugins-2026-09-01"`

  - `"spend-limit-reads-2026-09-26"`

  - `"telemetry-destinations-2026-08-11"`

  - `"webhooks-2026-10-07"`

  - `"admin-user-sign-out-2026-10-08"`

  - `"message-threads-2026-08-12"`

  - `"analytics-usage-cost-2026-08-24"`

  - `"experimental-claude-tag-2026-10-21"`

  - `"admin-ip-allowlist-2026-10-22"`

  - `"ce-claude-code-managed-settings-2026-10-06"`

  - `"ce-connectors-2026-09-16"`

  - `"ce-project-tags-2026-10-09"`

  - `"efs-2026-10-01"`

  - `"google-managed-data-controls-2026-09-01"`

  - `"mcp-client-2026-11-21"`

  - `"platform-efs-attestation-2026-11-05"`

  - `"resumption-2026-10-08"`

  - `"thinking-display-titles-2026-12-01"`

  - `"user-profiles-billing-2026-10-01"`

#### Returns

- `BetaClaudeCodeRBACGroupDefaultManagedSettings object`

  - `type: "claude_code_rbac_group_default_managed_settings"`

    Always `claude_code_rbac_group_default_managed_settings`.

    default: claude_code_rbac_group_default_managed_settings

  - `settings: map[unknown] or null`

    The default settings document, or `null` if none are set or the document can no longer be read. To tell these cases apart, check `updated_at`: it is `null` only when none are set. For an unreadable document, `settings` stays `null` until the document is replaced.

  - `updated_at: string or null`

    When the default settings last changed, in RFC 3339 format, or `null` if none are set.

    format: date-time

#### Errors

Any method can also return the general [HTTP errors](https://platform.claude.com/docs/en/api/errors?sdk=http).

Each code below is the value of `error.details.error_code` in the response body.

- `cmek_feature_unsupported` (HTTP status 400)

  This stored settings document currently cannot be read or replaced. Contact support, or, if you no longer need these settings, delete the group's settings or clear the default.

- `cmek_key_disabled` (HTTP status 400)

  The workspace's customer-managed encryption key is disabled or revoked. Re-enable the key, then retry.

#### Example

```bash
curl https://api.anthropic.com/v1/organizations/claude_code/managed_settings/rbac_group_default \
    -H 'anthropic-version: 2026-10-21' \
    -H 'anthropic-beta: ce-claude-code-managed-settings-2026-10-06' \
    -H "Authorization: Bearer $ANTHROPIC_API_KEY"
```

##### Response (200)

```json
{
  "settings": {
    "foo": "bar"
  },
  "type": "claude_code_rbac_group_default_managed_settings",
  "updated_at": "2019-12-27T18:11:19.117Z"
}
```
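
Because `settings` is `null` both when nothing is set and when the stored document is unreadable, a caller has to look at `updated_at` as well. A minimal sketch of that check, assuming a `200` response body on standard input; the helper name `default_settings_state` and the labels it prints are hypothetical.

```bash
# Hypothetical helper: classify a 200 response body read from stdin.
default_settings_state() {
  # Drop whitespace so pretty-printed and compact JSON match the same patterns.
  body=$(tr -d ' \t\r\n')
  case $body in
    *'"settings":{'*)      echo 'set' ;;         # a document is stored and readable
    *'"updated_at":null'*) echo 'unset' ;;       # no default settings are set
    *'"settings":null'*)   echo 'unreadable' ;;  # stored, but can no longer be read
    *)                     return 1 ;;           # not the expected response shape
  esac
}

echo '{"settings": null, "updated_at": null}' | default_settings_state  # unset
```

The object case is tested first so that keys nested inside a stored document cannot trigger the later patterns.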

### Update RBAC Group Default Claude Code Managed Settings

**POST** `/v1/organizations/claude_code/managed_settings/rbac_group_default`

Set or replace the default Claude Code managed settings, or clear them with `null`.

**Accepted credentials:** an organization-level Admin API key with the `write:claude_code_managed_settings` scope.

Every request must include the beta header `anthropic-beta: ce-claude-code-managed-settings-2026-10-06`. A request without it, or from an organization not enabled for this beta, returns `404`. The Claude Code Managed Settings API is in beta and is available to Claude Enterprise organizations only.

A write that returns `503` may still have been applied. Retrying it is safe.
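
One way to act on this is to resend the same body only when the status is `503`. In the sketch below, the helper name `write_default_settings`, the three attempts, and the delays are assumptions, not values the API prescribes.

```bash
# Hypothetical helper: POST the JSON request body in file $1, retrying only on 503.
write_default_settings() {
  body_file=$1
  for attempt in 1 2 3; do  # attempt count is an assumption
    # -w appends the HTTP status code on its own final line.
    response=$(curl -sS -w '\n%{http_code}' \
        -H 'Content-Type: application/json' \
        -H 'anthropic-version: 2026-10-21' \
        -H 'anthropic-beta: ce-claude-code-managed-settings-2026-10-06' \
        -H "Authorization: Bearer $ANTHROPIC_API_KEY" \
        --data-binary "@$body_file" \
        https://api.anthropic.com/v1/organizations/claude_code/managed_settings/rbac_group_default) || return 1
    http_status=$(printf '%s\n' "$response" | tail -n 1)

    if [ "$http_status" != 503 ]; then
      # Print the body without the status line; succeed only on 200.
      printf '%s\n' "$response" | sed '$d'
      if [ "$http_status" = 200 ]; then return 0; else return 1; fi
    fi
    # Wait 2s, then 4s (assumed delays); no wait after the last attempt.
    if [ "$attempt" -lt 3 ]; then sleep "$((attempt * 2))"; fi
  done
  return 1
}
```

Reading the body from a file keeps a large settings document off the command line.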

#### Headers

- `"anthropic-version": optional string`

  The version of the Claude API you want to use.

  Read more about versioning and our version history [here](https://platform.claude.com/docs/en/api/versioning?sdk=http).

- `"anthropic-beta": array of AnthropicBeta`

  This endpoint is in beta: requests must send `ce-claude-code-managed-settings-2026-10-06` in this header.

  - `string`

  - `"computer-use-2024-10-22"`

  - `"computer-use-2025-01-24"`

  - `"output-128k-2025-02-19"`

  - `"mcp-client-2025-04-04"`

  - `"mcp-client-2025-11-20"`

  - `"dev-full-thinking-2025-05-14"`

  - `"interleaved-thinking-2025-05-14"`

  - `"code-execution-2025-05-22"`

  - `"context-1m-2025-08-07"`

  - `"context-management-2025-06-27"`

  - `"model-context-window-exceeded-2025-08-26"`

  - `"fast-mode-2026-02-01"`

  - `"output-300k-2026-03-24"`

  - `"user-profiles-2026-03-24"`

  - `"user-profiles-2026-08-18"`

  - `"user-profiles-2026-09-04"`

  - `"advisor-tool-2026-03-01"`

  - `"managed-agents-2026-04-01"`

  - `"dreaming-2026-04-21"`

  - `"thinking-token-count-2026-05-13"`

  - `"server-side-fallback-2026-06-01"`

  - `"server-side-fallback-2026-07-01"`

  - `"fallback-credit-2026-06-01"`

  - `"fallback-credit-2026-07-01"`

  - `"agent-memory-2026-07-22"`

  - `"mid-conversation-tool-changes-2026-07-01"`

  - `"compact-2026-01-12"`

  - `"computer-use-2025-11-24"`

  - `"mcp-tunnels-2026-06-22"`

  - `"structured-outputs-2025-11-13"`

  - `"task-budgets-2026-03-13"`

  - `"thinking-display-updates-2026-08-18"`

  - `"mid-conversation-output-config-2026-07-01"`

  - `"thinking-binding-controls-2026-08-01"`

  - `"mid-conversation-system-clear-at-2026-08-21"`

  - `"compact-2026-09-04"`

  - `"inline-tools-2026-09-15"`

  - `"mcp-client-2026-09-15"`

  - `"ce-plugins-2026-09-01"`

  - `"spend-limit-reads-2026-09-26"`

  - `"telemetry-destinations-2026-08-11"`

  - `"webhooks-2026-10-07"`

  - `"admin-user-sign-out-2026-10-08"`

  - `"message-threads-2026-08-12"`

  - `"analytics-usage-cost-2026-08-24"`

  - `"experimental-claude-tag-2026-10-21"`

  - `"admin-ip-allowlist-2026-10-22"`

  - `"ce-claude-code-managed-settings-2026-10-06"`

  - `"ce-connectors-2026-09-16"`

  - `"ce-project-tags-2026-10-09"`

  - `"efs-2026-10-01"`

  - `"google-managed-data-controls-2026-09-01"`

  - `"mcp-client-2026-11-21"`

  - `"platform-efs-attestation-2026-11-05"`

  - `"resumption-2026-10-08"`

  - `"thinking-display-titles-2026-12-01"`

  - `"user-profiles-billing-2026-10-01"`

#### Body parameters

- `settings: map[unknown] or null`

  The whole settings document, as a JSON object of Claude Code managed settings. An object replaces any stored document; `null` clears the default settings. The document can be at most 1 MiB, measured as compact JSON with non-ASCII characters written as Unicode escapes.
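
The measured size can exceed the file size, because a character such as `é` takes 2 bytes in UTF-8 but 6 as `\u00e9`. The sketch below estimates the measured size before sending. It assumes the file already holds compact, valid UTF-8 JSON and that characters above U+FFFF are escaped as surrogate pairs (12 characters); the helper name `escaped_size` is hypothetical, and the server's exact count may differ slightly.

```bash
# Hypothetical helper: estimate the escaped size of compact UTF-8 JSON in file $1.
escaped_size() {
  # ASCII bytes from space upward count once (a trailing newline is ignored).
  ascii=$(LC_ALL=C tr -cd '\040-\177' < "$1" | wc -c)
  # Lead bytes of 2- and 3-byte sequences: one \uXXXX escape each.
  bmp=$(LC_ALL=C tr -cd '\302-\357' < "$1" | wc -c)
  # Lead bytes of 4-byte sequences: assumed to become a surrogate pair each.
  astral=$(LC_ALL=C tr -cd '\360-\364' < "$1" | wc -c)
  echo $((ascii + 6 * bmp + 12 * astral))
}

# Hypothetical helper: succeed when the estimate is within 1 MiB (1,048,576 bytes).
fits_limit() {
  [ "$(escaped_size "$1")" -le 1048576 ]
}
```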

#### Returns

- `BetaClaudeCodeRBACGroupDefaultManagedSettings object`

  - `type: "claude_code_rbac_group_default_managed_settings"`

    Always `claude_code_rbac_group_default_managed_settings`.

    default: claude_code_rbac_group_default_managed_settings

  - `settings: map[unknown] or null`

    The default settings document, or `null` if none are set or the document can no longer be read. To tell these cases apart, check `updated_at`: it is `null` only when none are set. For an unreadable document, `settings` stays `null` until the document is replaced.

  - `updated_at: string or null`

    When the default settings last changed, in RFC 3339 format, or `null` if none are set.

    format: date-time

#### Errors

Any method can also return the general [HTTP errors](https://platform.claude.com/docs/en/api/errors?sdk=http).

Each code below is the value of `error.details.error_code` in the response body.

- `cmek_feature_unsupported` (HTTP status 400)

  This stored settings document currently cannot be read or replaced. Contact support, or, if you no longer need these settings, delete the group's settings or clear the default.

- `cmek_key_disabled` (HTTP status 400)

  The workspace's customer-managed encryption key is disabled or revoked. Re-enable the key, then retry.

- `request_body_timeout` (HTTP status 400)

  The request body did not finish arriving in time, so nothing was done. Send a smaller body, or send it over a faster connection.

- `settings_document_limit_exceeded` (HTTP status 400)

  The organization has reached its limit of settings documents, counting unused ones. An owner can remove unused documents in claude.ai. Deleting a group's settings or clearing the default settings also frees a document, if nothing else uses it. None of these works once the organization has also reached its settings history limit.

- `settings_history_limit_exceeded` (HTTP status 400)

  The organization has reached its settings history limit, a cap on stored versions of its settings documents. Nothing in the API or claude.ai lowers the count, so contact support. At the limit, requests that create or delete group settings, create or clear the default settings, or reorder are refused. Changing the mode still works, unless the change would copy the organization settings into a new default.

- `sandbox_egress_restricted` (HTTP status 403)

  The request came from a Claude sandbox with restricted network access, which is not allowed to make this request. Send it from outside the sandbox, or from a sandbox with unrestricted network access.

#### Example

```bash
curl https://api.anthropic.com/v1/organizations/claude_code/managed_settings/rbac_group_default \
    -H 'Content-Type: application/json' \
    -H 'anthropic-version: 2026-10-21' \
    -H 'anthropic-beta: ce-claude-code-managed-settings-2026-10-06' \
    -H "Authorization: Bearer $ANTHROPIC_API_KEY" \
    -d '{
          "settings": {
            "permissions": {
              "deny": [
                "Read(./.env)"
              ]
            }
          }
        }'
```

##### Response (200)

```json
{
  "settings": {
    "foo": "bar"
  },
  "type": "claude_code_rbac_group_default_managed_settings",
  "updated_at": "2019-12-27T18:11:19.117Z"
}
```
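
Clearing the default settings uses the same endpoint with `settings` set to `null`. A minimal sketch; the helper name `clear_default_settings` is hypothetical.

```bash
# Hypothetical helper: clear the default settings by sending a JSON null.
clear_default_settings() {
  # --fail makes curl exit non-zero on HTTP 400 and above.
  curl -sS --fail \
      -H 'Content-Type: application/json' \
      -H 'anthropic-version: 2026-10-21' \
      -H 'anthropic-beta: ce-claude-code-managed-settings-2026-10-06' \
      -H "Authorization: Bearer $ANTHROPIC_API_KEY" \
      -d '{"settings": null}' \
      https://api.anthropic.com/v1/organizations/claude_code/managed_settings/rbac_group_default
}
```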

## Organization › Claude Tag › Slack Channels

### Set Up Slack Channel

**POST** `/v1/organizations/claude_tag/slack_channels`

Set up a Slack channel for Claude Tag and return it with its identifier. If the channel is already set up (in claude.ai, by Claude's first use in it, or by an earlier request), the existing channel is returned, so the request can be repeated. `settings`, when sent, is applied the same way an update applies it.

Before a channel is set up, Claude's Slack app confirms with Slack that the channel is in the workspace, is not archived, and is visible to the app. A channel that fails this confirmation returns 404.

Setting up the channel and applying `settings` are two separate steps. When the second step is refused, the response is that refusal, the channel stays set up with every setting unset, and the error's `details.slack_channel_id` holds the channel's identifier.
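
A caller may want to tell a refusal of `settings` apart from a request that failed outright. The sketch below does so by looking for `slack_channel_id` in the error body. The helper name `set_up_channel` and its output strings are hypothetical, and the `sed` extraction is a shortcut in place of a real JSON parser.

```bash
# Hypothetical helper: send the JSON request body in $1 and report the outcome.
set_up_channel() {
  # -w appends the HTTP status code on its own final line.
  response=$(curl -sS -w '\n%{http_code}' \
      -H 'Content-Type: application/json' \
      -H 'anthropic-version: 2026-10-21' \
      -H 'anthropic-beta: experimental-claude-tag-2026-10-21' \
      -H "Authorization: Bearer $ANTHROPIC_API_KEY" \
      -d "$1" \
      https://api.anthropic.com/v1/organizations/claude_tag/slack_channels) || return 1
  http_status=$(printf '%s\n' "$response" | tail -n 1)

  if [ "$http_status" = 200 ]; then
    echo 'ready'
    return 0
  fi
  # An identifier in the error details means set-up ran but settings did not apply.
  channel=$(printf '%s\n' "$response" |
      sed -n 's/.*"slack_channel_id": *"\([^"]*\)".*/\1/p')
  if [ -n "$channel" ]; then
    echo "settings not applied: $channel"
  else
    echo "failed: HTTP $http_status"
  fi
  return 1
}
```

Since the request can be repeated, one way to recover from a refusal is to resend it with corrected `settings`.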

#### Headers

- `"anthropic-version": optional string`

  The version of the Claude API you want to use.

  Read more about versioning and our version history [here](https://platform.claude.com/docs/en/api/versioning?sdk=http).

- `"anthropic-beta": optional array of AnthropicBeta`

  This endpoint is in beta: requests must send `experimental-claude-tag-2026-10-21` in this header.

  - `string`

  - `"computer-use-2024-10-22"`

  - `"computer-use-2025-01-24"`

  - `"output-128k-2025-02-19"`

  - `"mcp-client-2025-04-04"`

  - `"mcp-client-2025-11-20"`

  - `"dev-full-thinking-2025-05-14"`

  - `"interleaved-thinking-2025-05-14"`

  - `"code-execution-2025-05-22"`

  - `"context-1m-2025-08-07"`

  - `"context-management-2025-06-27"`

  - `"model-context-window-exceeded-2025-08-26"`

  - `"fast-mode-2026-02-01"`

  - `"output-300k-2026-03-24"`

  - `"user-profiles-2026-03-24"`

  - `"user-profiles-2026-08-18"`

  - `"user-profiles-2026-09-04"`

  - `"advisor-tool-2026-03-01"`

  - `"managed-agents-2026-04-01"`

  - `"dreaming-2026-04-21"`

  - `"thinking-token-count-2026-05-13"`

  - `"server-side-fallback-2026-06-01"`

  - `"server-side-fallback-2026-07-01"`

  - `"fallback-credit-2026-06-01"`

  - `"fallback-credit-2026-07-01"`

  - `"agent-memory-2026-07-22"`

  - `"mid-conversation-tool-changes-2026-07-01"`

  - `"compact-2026-01-12"`

  - `"computer-use-2025-11-24"`

  - `"mcp-tunnels-2026-06-22"`

  - `"structured-outputs-2025-11-13"`

  - `"task-budgets-2026-03-13"`

  - `"thinking-display-updates-2026-08-18"`

  - `"mid-conversation-output-config-2026-07-01"`

  - `"thinking-binding-controls-2026-08-01"`

  - `"mid-conversation-system-clear-at-2026-08-21"`

  - `"compact-2026-09-04"`

  - `"inline-tools-2026-09-15"`

  - `"mcp-client-2026-09-15"`

  - `"ce-plugins-2026-09-01"`

  - `"spend-limit-reads-2026-09-26"`

  - `"telemetry-destinations-2026-08-11"`

  - `"webhooks-2026-10-07"`

  - `"admin-user-sign-out-2026-10-08"`

  - `"message-threads-2026-08-12"`

  - `"analytics-usage-cost-2026-08-24"`

  - `"experimental-claude-tag-2026-10-21"`

  - `"admin-ip-allowlist-2026-10-22"`

  - `"ce-claude-code-managed-settings-2026-10-06"`

  - `"ce-connectors-2026-09-16"`

  - `"ce-project-tags-2026-10-09"`

  - `"efs-2026-10-01"`

  - `"google-managed-data-controls-2026-09-01"`

  - `"mcp-client-2026-11-21"`

  - `"platform-efs-attestation-2026-11-05"`

  - `"resumption-2026-10-08"`

  - `"thinking-display-titles-2026-12-01"`

  - `"user-profiles-billing-2026-10-01"`

#### Body parameters

- `slack: BetaClaudeTagSlackChannelIdentifiers`

  Slack's own identifiers for the channel to set up. The organization must own the workspace.

  - `channel_id: string`

    Slack's identifier for the channel, starting with `C` or `G`, such as `C0456EFGH`.

    minLength: 2, maxLength: 32

  - `workspace_id: string`

    Slack's identifier for the workspace the channel is in, starting with `T`, such as `T0123ABCD`.

    minLength: 2, maxLength: 32

- `settings: optional BetaClaudeTagSettingsCreate`

  Settings to store on the channel, applied the same way Update Slack Channel applies them.

  - `enabled: optional boolean or null`

    Whether Claude is on. `true` on a channel turns Claude on in it even when its workspace stores `false`. Null clears it.

  - `environment_id: optional string or null`

    The environment Claude's sessions run in: either the identifier of one of the organization's active environments, starting with `env_`, or the identifier of one of its self-hosted runner pools that every member may use, starting with `ccpool_`. Null clears it.

    minLength: 1, maxLength: 64

  - `guest_policy: optional BetaClaudeTagGuestPolicy or null`

    What Claude does in a channel while a Slack guest is in it. Null clears it.

    - `BetaClaudeTagGuestPolicyAllow object`

      Claude answers in the channel.

      - `type: "allow"`

    - `BetaClaudeTagGuestPolicyRestrict object`

      Claude does not answer in the channel.

      - `type: "restrict"`

    - `BetaClaudeTagGuestPolicyChannelOnly object`

      Claude answers with only the Bundles attached to the channel itself.

      - `type: "channel_only"`

  - `instructions: optional string or null`

    Instructions for Claude, up to 8,192 characters after leading and trailing white space is trimmed. Null or blank text clears them.

  - `model: optional string or null`

    The model Claude uses: the identifier of a model, or the name of a model line, that the organization is entitled to for Claude Tag. Null clears it.

    minLength: 1, maxLength: 128

  - `reply_mode: optional BetaClaudeTagReplyMode or null`

    How Claude takes part in the channel: `automatic`, `mention_only`, `always_awake` or `thread`. Only a channel takes a reply mode: a workspace update that sends a value is refused, and one that sends null changes nothing.

    A stored reply mode can be changed but never cleared. Null sent to a channel that stores no reply mode changes nothing, and null sent to a channel that stores one is refused. To get Claude's default behavior, send `automatic`.

    - `BetaClaudeTagReplyModeAutomatic object`

      Claude reads along and joins in when it can help, and pauses on its own in quiet or busy channels.

      - `type: "automatic"`

    - `BetaClaudeTagReplyModeMentionOnly object`

      Claude replies only when it is @-mentioned.

      - `type: "mention_only"`

    - `BetaClaudeTagReplyModeAlwaysAwake object`

      Like `automatic`, but Claude never pauses on its own. Available where it is enabled for the channel.

      - `type: "always_awake"`

    - `BetaClaudeTagReplyModeThread object`

      Every new top-level message in the channel gets its own reply from Claude, in a thread under it. Available where it is enabled for the channel, and only once Claude has been used in the channel.

      - `type: "thread"`
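
Unlike the other settings, `reply_mode` is not cleared by null. The sketch below restates its rules as a decision table. The helper name `reply_mode_outcome`, the `none` marker for "nothing stored", and the output strings are hypothetical, and it ignores whether `always_awake` or `thread` is available for the channel.

```bash
# Hypothetical helper. Arguments: target (channel|workspace),
# stored mode (or "none"), and the mode sent (or "null").
reply_mode_outcome() {
  case "$1:$2:$3" in
    workspace:*:null)  echo 'unchanged' ;;  # null on a workspace changes nothing
    workspace:*)       echo 'refused' ;;    # only a channel takes a value
    channel:none:null) echo 'unchanged' ;;  # nothing stored, nothing changes
    channel:*:null)    echo 'refused' ;;    # a stored mode is never cleared
    channel:*)         echo "stores $3" ;;  # assumes the mode is available
  esac
}

reply_mode_outcome channel mention_only null       # refused
reply_mode_outcome channel mention_only automatic  # stores automatic
```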

#### Returns

- `BetaClaudeTagSlackChannel object`

  A Slack channel set up for Claude Tag, with the settings it stores or, with `include_inherited`, the settings that apply in it.

  - `type: "slack_channel"`

  - `id: string`

    The channel's identifier, starting with `slch_`. It stays the same for as long as the channel is set up, with one exception: a channel that is not configured can get a new identifier. A channel that is removed and set up again also gets a new one. The old identifier keeps returning 404; to find the new one, look the channel up by its Slack identifiers.

  - `created_at: string`

    Time the channel was set up, by whichever route. It stays the same for as long as `id` does.

    format: date-time

  - `settings: BetaClaudeTagSettings`

    What the channel itself stores or, with `include_inherited`, what applies in it. `sources` says which.

    - `enabled: boolean or null`

      Whether Claude is on. The nearest settings level that sets it decides.

    - `environment_id: string or null`

      The environment Claude's sessions run in, starting with `env_`, or the identifier of a self-hosted runner pool, starting with `ccpool_`. The nearest settings level that sets it decides.

    - `guest_policy: BetaClaudeTagGuestPolicy or null`

      What Claude does in a channel while a Slack guest is in it. The nearest settings level that sets it decides.

      - `BetaClaudeTagGuestPolicyAllow object`

        Claude answers in the channel.

        - `type: "allow"`

      - `BetaClaudeTagGuestPolicyRestrict object`

        Claude does not answer in the channel.

        - `type: "restrict"`

      - `BetaClaudeTagGuestPolicyChannelOnly object`

        Claude answers with only the Bundles attached to the channel itself.

        - `type: "channel_only"`

    - `instructions: string or null`

      Instructions for Claude. Instructions add up: the text from every settings level that sets them is joined, broadest first.

    - `model: string or null`

      The model Claude uses: a model identifier or the name of a model line. The nearest settings level that sets it decides. When none does, Claude uses the product's default model.

    - `reply_mode: BetaClaudeTagReplyMode or null`

      How Claude takes part in the channel. Only a channel stores a reply mode, and no settings level passes one on, so it is always null on a workspace. Null on a channel means the channel stores none yet: Claude then follows the reply mode chosen in Slack if there is one, and `automatic` otherwise. A stored reply mode can be changed but never cleared.

      - `BetaClaudeTagReplyModeAutomatic object`

        Claude reads along and joins in when it can help, and pauses on its own in quiet or busy channels.

        - `type: "automatic"`

      - `BetaClaudeTagReplyModeMentionOnly object`

        Claude replies only when it is @-mentioned.

        - `type: "mention_only"`

      - `BetaClaudeTagReplyModeAlwaysAwake object`

        Like `automatic`, but Claude never pauses on its own. Available where it is enabled for the channel.

        - `type: "always_awake"`

      - `BetaClaudeTagReplyModeThread object`

        Every new top-level message in the channel gets its own reply from Claude, in a thread under it. Available where it is enabled for the channel, and only once Claude has been used in the channel.

        - `type: "thread"`

  - `slack: BetaClaudeTagSlackChannelIdentifiers`

    Slack's own identifiers for the channel.

    - `channel_id: string`

      Slack's identifier for the channel, starting with `C` or `G`, such as `C0456EFGH`.

      minLength: 2, maxLength: 32

    - `workspace_id: string`

      Slack's identifier for the workspace the channel is in, starting with `T`, such as `T0123ABCD`.

      minLength: 2, maxLength: 32

  - `sources: BetaClaudeTagSettingSources`

    For each setting, the settings level its value in `settings` comes from.

    - `enabled: BetaClaudeTagSettingSource or null`

      The settings level `enabled` comes from.

      - `BetaClaudeTagSlackChannelSettingSource object`

        The value comes from the addressed Slack channel itself.

        - `type: "slack_channel"`

        - `slack_channel_id: string`

          The channel's identifier, starting with `slch_`.

      - `BetaClaudeTagSlackWorkspaceSettingSource object`

        The value comes from a Slack workspace of the organization.

        - `type: "slack_workspace"`

        - `slack_workspace_id: string`

          The workspace's identifier, starting with `slws_`.

      - `BetaClaudeTagSlackParentChannelSettingSource object`

        The value comes from the channel that a code channel was started from. A parent channel contributes `instructions` and `environment_id` only.

        - `type: "slack_parent_channel"`

        - `slack_channel_id: string`

          The parent channel's identifier, starting with `slch_`.

      - `BetaClaudeTagSlackDefaultSettingSource object`

        The value comes from the organization's Slack defaults, which have no identifier.

        - `type: "slack_default"`

      - `BetaClaudeTagDefaultSettingSource object`

        No settings level sets a value, and the built-in default applies.

        - `type: "default"`

      - `BetaClaudeTagSlackGridChannelSettingSource object`

        The value comes from the addressed channel as it is set up under another workspace of its Enterprise Grid: a channel shared across the Grid keeps one Slack channel identifier in every workspace that sees it.

        - `type: "slack_grid_channel"`

        - `slack: BetaClaudeTagSlackChannelIdentifiers`

          Slack's own identifiers for the channel under that other workspace.

    - `environment_id: BetaClaudeTagSettingSource or null`

      The settings level `environment_id` comes from.

    - `guest_policy: BetaClaudeTagSettingSource or null`

      The settings level `guest_policy` comes from.

    - `instructions: array of BetaClaudeTagSettingSource`

      Every settings level that contributes text to `instructions`, broadest first, in the order their text is joined. Empty when none does.

      - `BetaClaudeTagSlackChannelSettingSource object`

        The value comes from the addressed Slack channel itself.

      - `BetaClaudeTagSlackWorkspaceSettingSource object`

        The value comes from a Slack workspace of the organization.

      - `BetaClaudeTagSlackParentChannelSettingSource object`

        The value comes from the channel that a code channel was started from. A parent channel contributes `instructions` and `environment_id` only.

      - `BetaClaudeTagSlackDefaultSettingSource object`

        The value comes from the organization's Slack defaults, which have no identifier.

      - `BetaClaudeTagDefaultSettingSource object`

        No settings level sets a value, and the built-in default applies.

      - `BetaClaudeTagSlackGridChannelSettingSource object`

        The value comes from the addressed channel as it is set up under another workspace of its Enterprise Grid: a channel shared across the Grid keeps one Slack channel identifier in every workspace that sees it.

    - `model: BetaClaudeTagSettingSource or null`

      The settings level `model` comes from.

    - `reply_mode: BetaClaudeTagSettingSource or null`

      The settings level `reply_mode` comes from: the channel when it stores one. With `include_inherited=true` and no stored mode it is `default`.

  - `updated_at: string`

    Time Claude Tag's record of the channel last changed. It moves on every change to a setting, and it can also move when data that no response includes changes. Treat a later value as a signal to read the channel again, not as proof that a setting changed. Attaching or detaching a Bundle does not by itself move it.

    format: date-time
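
Inherited settings combine in two ways: for most settings the nearest level that sets a value decides, while `instructions` are joined broadest first. The sketch below models both with three levels (Slack defaults, workspace, channel). The helper names and the empty string for "not set" are the sketch's own; `include_inherited=true` returns the resolved values directly.

```bash
# Hypothetical helper: arguments run broadest to nearest; the last non-empty one wins.
nearest_setting() {
  result=
  for value in "$@"; do
    if [ -n "$value" ]; then result=$value; fi
  done
  printf '%s\n' "$result"
}

# Hypothetical helper: print every non-empty argument in order, one per line.
joined_instructions() {
  for text in "$@"; do
    if [ -n "$text" ]; then printf '%s\n' "$text"; fi
  done
}

# Order: Slack defaults, workspace, channel.
nearest_setting '' false true  # true
joined_instructions 'Be polite.' '' 'Keep replies short.'
```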

#### Errors

Any method can also return the general [HTTP errors](https://platform.claude.com/docs/en/api/errors?sdk=http).

Each code below is the value of `error.details.error_code` in the response body.

- `slack_channel_set_up_settings_refused` (HTTP status 400)

  The request set the channel up, and `settings` was then refused. The channel stays set up with every setting unset.

- `api_key_scope_missing` (HTTP status 403)

  The API key lacks the scope the request needs: `read:claude_tag` for a read, `write:claude_tag` for a change.

- `claude_tag_writes_not_enabled` (HTTP status 403)

  Changes through the Claude Tag API are not enabled for the organization.

- `compliance_configuration_restricted` (HTTP status 403)

  The organization's compliance configuration does not let Claude Tag store anything new.

- `organization_level_scoped_api_key_required` (HTTP status 403)

  The credential is not a scoped API key that is bound at the organization level.

- `environment_not_found` (HTTP status 404)

  `settings.environment_id` names no Environment within the organization's reach.

- `slack_channel_set_up_environment_not_found` (HTTP status 404)

  The request set the channel up, but `settings.environment_id` names no Environment within the organization's reach. The channel stays set up with every setting unset.

- `slack_channel_set_up_settings_conflict` (HTTP status 409)

  The request set the channel up, and something else then changed or removed the channel. No part of `settings` was stored.

#### Example

```bash
curl https://api.anthropic.com/v1/organizations/claude_tag/slack_channels \
    -H 'Content-Type: application/json' \
    -H 'anthropic-version: 2026-10-21' \
    -H 'anthropic-beta: experimental-claude-tag-2026-10-21' \
    -H "Authorization: Bearer $ANTHROPIC_API_KEY" \
    -d '{
          "slack": {
            "channel_id": "C0456EFGH",
            "workspace_id": "T0123ABCD"
          },
          "settings": {
            "enabled": true,
            "instructions": "Keep replies short."
          }
        }'
```

##### Response (200)

```json
{
  "id": "id",
  "created_at": "2019-12-27T18:11:19.117Z",
  "settings": {
    "enabled": true,
    "environment_id": "environment_id",
    "guest_policy": {
      "type": "allow"
    },
    "instructions": "instructions",
    "model": "model",
    "reply_mode": {
      "type": "automatic"
    }
  },
  "slack": {
    "channel_id": "C0456EFGH",
    "workspace_id": "T0123ABCD"
  },
  "sources": {
    "enabled": {
      "slack_channel_id": "slack_channel_id",
      "type": "slack_channel"
    },
    "environment_id": {
      "slack_channel_id": "slack_channel_id",
      "type": "slack_channel"
    },
    "guest_policy": {
      "slack_channel_id": "slack_channel_id",
      "type": "slack_channel"
    },
    "instructions": [
      {
        "slack_channel_id": "slack_channel_id",
        "type": "slack_channel"
      }
    ],
    "model": {
      "slack_channel_id": "slack_channel_id",
      "type": "slack_channel"
    },
    "reply_mode": {
      "slack_channel_id": "slack_channel_id",
      "type": "slack_channel"
    }
  },
  "type": "slack_channel",
  "updated_at": "2019-12-27T18:11:19.117Z"
}
```

### List Slack Channels

**GET** `/v1/organizations/claude_tag/slack_channels`

List the Slack channels that are set up in one Slack workspace, newest first by `created_at`. Channels that are not set up are not listed; Slack holds the full list of a workspace's channels. A workspace that the organization owns only through a Slack Enterprise Grid returns 404 until it is set up.

To look up one channel by its Slack identifiers, also pass `slack_channel_id`. `data` then holds that channel, or is empty when the channel is not set up, and `limit` and `page` are ignored.

With `include_inherited=true`, each channel's `settings` holds what applies in it. If a settings level cannot be read, the request fails with 503 rather than resolving against it. A `page` cursor resumes only a request with the same `include_inherited` value.
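
The single-channel lookup is one way to find a channel's current `slch_` identifier from its Slack identifiers. In the sketch below, the helper name `find_channel_id` and its exit codes are hypothetical, and the `sed` extraction is a shortcut in place of a real JSON parser.

```bash
# Hypothetical helper: print the slch_ identifier for workspace $1 and channel $2.
# Exit codes (assumed): 0 found, 1 not set up, 2 request failed.
find_channel_id() {
  # -G sends the --data-urlencode pairs as query parameters.
  body=$(curl -sS --fail -G \
      --data-urlencode "slack_workspace_id=$1" \
      --data-urlencode "slack_channel_id=$2" \
      -H 'anthropic-version: 2026-10-21' \
      -H 'anthropic-beta: experimental-claude-tag-2026-10-21' \
      -H "Authorization: Bearer $ANTHROPIC_API_KEY" \
      https://api.anthropic.com/v1/organizations/claude_tag/slack_channels) || return 2
  # Match the exact key "id"; keys such as "slack_channel_id" do not match.
  channel=$(printf '%s\n' "$body" | sed -n 's/.*"id": *"\(slch_[^"]*\)".*/\1/p')
  [ -n "$channel" ] || return 1  # empty data: the channel is not set up
  echo "$channel"
}
```

For example, `find_channel_id T0123ABCD C0456EFGH`.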

#### Query parameters

- `slack_workspace_id: string`

  The Slack workspace whose channels to list: Slack's identifier for it, as in the channel object's `slack.workspace_id`, not the workspace object's `id`.

- `include_inherited: optional boolean`

  When `true`, `settings` holds what applies in each channel once the settings levels above it are taken into account, and every member of `sources` names the level a value comes from. When `false` or left out, `settings` holds what each channel itself stores.

- `limit: optional number`

  Number of items to return per page, between 1 and 100. Defaults to 20.

  format: int32, maximum: 100

- `page: optional string`

  Opaque cursor from a previous response's `next_page`.

- `slack_channel_id: optional string`

  Slack's identifier for one channel of that workspace, as in the channel object's `slack.channel_id`, not the channel object's `id`. When it is passed, `data` holds that channel alone, or nothing when the channel is not set up.
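
The parameters above can be combined into a paging loop that sends the same `include_inherited` value with every cursor. A minimal sketch that stops when `next_page` is null on the last page; the helper name `list_channels` is hypothetical, and the `sed` extraction is a shortcut in place of a real JSON parser.

```bash
# Hypothetical helper: print each page of channels for Slack workspace $1.
list_channels() {
  workspace=$1
  page=
  while :; do
    # Rebuild the query each time so include_inherited never changes between pages.
    set -- --data-urlencode "slack_workspace_id=$workspace" \
           --data-urlencode 'include_inherited=true' \
           --data-urlencode 'limit=100'
    if [ -n "$page" ]; then set -- "$@" --data-urlencode "page=$page"; fi

    body=$(curl -sS --fail -G "$@" \
        -H 'anthropic-version: 2026-10-21' \
        -H 'anthropic-beta: experimental-claude-tag-2026-10-21' \
        -H "Authorization: Bearer $ANTHROPIC_API_KEY" \
        https://api.anthropic.com/v1/organizations/claude_tag/slack_channels) || return 1
    printf '%s\n' "$body"

    # next_page is null on the last page, so the pattern finds no string there.
    page=$(printf '%s\n' "$body" | sed -n 's/.*"next_page": *"\([^"]*\)".*/\1/p')
    [ -n "$page" ] || return 0
  done
}
```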

#### Headers

- `"anthropic-version": optional string`

  The version of the Claude API you want to use.

  Read more about versioning and our version history [here](https://platform.claude.com/docs/en/api/versioning?sdk=http).

- `"anthropic-beta": optional array of AnthropicBeta`

  This endpoint is in beta: requests must send `experimental-claude-tag-2026-10-21` in this header.

  - `string`

  - `"computer-use-2024-10-22"`

  - `"computer-use-2025-01-24"`

  - `"output-128k-2025-02-19"`

  - `"mcp-client-2025-04-04"`

  - `"mcp-client-2025-11-20"`

  - `"dev-full-thinking-2025-05-14"`

  - `"interleaved-thinking-2025-05-14"`

  - `"code-execution-2025-05-22"`

  - `"context-1m-2025-08-07"`

  - `"context-management-2025-06-27"`

  - `"model-context-window-exceeded-2025-08-26"`

  - `"fast-mode-2026-02-01"`

  - `"output-300k-2026-03-24"`

  - `"user-profiles-2026-03-24"`

  - `"user-profiles-2026-08-18"`

  - `"user-profiles-2026-09-04"`

  - `"advisor-tool-2026-03-01"`

  - `"managed-agents-2026-04-01"`

  - `"dreaming-2026-04-21"`

  - `"thinking-token-count-2026-05-13"`

  - `"server-side-fallback-2026-06-01"`

  - `"server-side-fallback-2026-07-01"`

  - `"fallback-credit-2026-06-01"`

  - `"fallback-credit-2026-07-01"`

  - `"agent-memory-2026-07-22"`

  - `"mid-conversation-tool-changes-2026-07-01"`

  - `"compact-2026-01-12"`

  - `"computer-use-2025-11-24"`

  - `"mcp-tunnels-2026-06-22"`

  - `"structured-outputs-2025-11-13"`

  - `"task-budgets-2026-03-13"`

  - `"thinking-display-updates-2026-08-18"`

  - `"mid-conversation-output-config-2026-07-01"`

  - `"thinking-binding-controls-2026-08-01"`

  - `"mid-conversation-system-clear-at-2026-08-21"`

  - `"compact-2026-09-04"`

  - `"inline-tools-2026-09-15"`

  - `"mcp-client-2026-09-15"`

  - `"ce-plugins-2026-09-01"`

  - `"spend-limit-reads-2026-09-26"`

  - `"telemetry-destinations-2026-08-11"`

  - `"webhooks-2026-10-07"`

  - `"admin-user-sign-out-2026-10-08"`

  - `"message-threads-2026-08-12"`

  - `"analytics-usage-cost-2026-08-24"`

  - `"experimental-claude-tag-2026-10-21"`

  - `"admin-ip-allowlist-2026-10-22"`

  - `"ce-claude-code-managed-settings-2026-10-06"`

  - `"ce-connectors-2026-09-16"`

  - `"ce-project-tags-2026-10-09"`

  - `"efs-2026-10-01"`

  - `"google-managed-data-controls-2026-09-01"`

  - `"mcp-client-2026-11-21"`

  - `"platform-efs-attestation-2026-11-05"`

  - `"resumption-2026-10-08"`

  - `"thinking-display-titles-2026-12-01"`

  - `"user-profiles-billing-2026-10-01"`

#### Returns

- `data: array of BetaClaudeTagSlackChannel`

  Channels on this page, newest first.

  - `type: "slack_channel"`

  - `id: string`

    The channel's identifier, starting with `slch_`. It stays the same for as long as the channel is set up, with one exception: a channel that is not configured can get a new one. A channel that is removed and set up again also gets a new one. From then on the old identifier returns 404; look the channel up by its Slack identifiers to find the new one.

  - `created_at: string`

    Time the channel was set up, by whichever route. It stays the same for as long as `id` does.

    format: date-time

  - `settings: BetaClaudeTagSettings`

    What the channel itself stores or, with `include_inherited`, what applies in it. `sources` names the level each value comes from.

    - `enabled: boolean or null`

      Whether Claude is on. The nearest settings level that sets it decides.

    - `environment_id: string or null`

      Where Claude's sessions run: the identifier of an environment, starting with `env_`, or of a self-hosted runner pool, starting with `ccpool_`. The nearest settings level that sets it decides.

    - `guest_policy: BetaClaudeTagGuestPolicy or null`

      What Claude does in a channel while a Slack guest is in it. The nearest settings level that sets it decides.

      - `BetaClaudeTagGuestPolicyAllow object`

        Claude answers in the channel.

        - `type: "allow"`

      - `BetaClaudeTagGuestPolicyRestrict object`

        Claude does not answer in the channel.

        - `type: "restrict"`

      - `BetaClaudeTagGuestPolicyChannelOnly object`

        Claude answers with only the Bundles attached to the channel itself.

        - `type: "channel_only"`

    - `instructions: string or null`

      Instructions for Claude. Instructions add up: the text from every settings level that sets them is joined, broadest level first.

    - `model: string or null`

      The model Claude uses: a model identifier or the name of a model line. The nearest settings level that sets it decides. When none does, Claude uses the product's default model.

    - `reply_mode: BetaClaudeTagReplyMode or null`

      How Claude takes part in the channel. Only a channel stores a reply mode, and no settings level passes one on, so it is always null on a workspace. Null on a channel means the channel stores none yet: Claude then follows the reply mode chosen in Slack, or `automatic` if none was chosen. A stored reply mode can be changed but never cleared.

      - `BetaClaudeTagReplyModeAutomatic object`

        Claude reads along and joins in when it can help, and pauses on its own in quiet or busy channels.

        - `type: "automatic"`

      - `BetaClaudeTagReplyModeMentionOnly object`

        Claude replies only when it is @-mentioned.

        - `type: "mention_only"`

      - `BetaClaudeTagReplyModeAlwaysAwake object`

        Like `automatic`, but Claude never pauses on its own. Available where it is enabled for the channel.

        - `type: "always_awake"`

      - `BetaClaudeTagReplyModeThread object`

        Every new top-level message in the channel gets its own reply from Claude, in a thread under it. Available where it is enabled for the channel, and only once Claude has been used in the channel.

        - `type: "thread"`

  - `slack: BetaClaudeTagSlackChannelIdentifiers`

    Slack's own identifiers for the channel.

    - `channel_id: string`

      Slack's identifier for the channel, starting with `C` or `G`, such as `C0456EFGH`.

      minLength: 2, maxLength: 32

    - `workspace_id: string`

      Slack's identifier for the workspace the channel is in, starting with `T`, such as `T0123ABCD`.

      minLength: 2, maxLength: 32

  - `sources: BetaClaudeTagSettingSources`

    For each setting, the settings level its value in `settings` comes from.

    - `enabled: BetaClaudeTagSettingSource or null`

      The settings level `enabled` comes from.

      - `BetaClaudeTagSlackChannelSettingSource object`

        The value comes from the addressed Slack channel itself.

        - `type: "slack_channel"`

        - `slack_channel_id: string`

          The channel's identifier, starting with `slch_`.

      - `BetaClaudeTagSlackWorkspaceSettingSource object`

        The value comes from a Slack workspace of the organization.

        - `type: "slack_workspace"`

        - `slack_workspace_id: string`

          The workspace's identifier, starting with `slws_`.

      - `BetaClaudeTagSlackParentChannelSettingSource object`

        The value comes from the channel that a code channel was started from. A parent channel contributes `instructions` and `environment_id` only.

        - `type: "slack_parent_channel"`

        - `slack_channel_id: string`

          The parent channel's identifier, starting with `slch_`.

      - `BetaClaudeTagSlackDefaultSettingSource object`

        The value comes from the organization's Slack defaults, which have no identifier.

        - `type: "slack_default"`

      - `BetaClaudeTagDefaultSettingSource object`

        No settings level sets a value, and the built-in default applies.

        - `type: "default"`

      - `BetaClaudeTagSlackGridChannelSettingSource object`

        The value comes from the addressed channel as it is set up under another workspace of its Enterprise Grid: a channel shared across the Grid keeps one Slack channel identifier in every workspace that sees it.

        - `type: "slack_grid_channel"`

        - `slack: BetaClaudeTagSlackChannelIdentifiers`

          Slack's own identifiers for the channel under that other workspace.

    - `environment_id: BetaClaudeTagSettingSource or null`

      The settings level `environment_id` comes from.

    - `guest_policy: BetaClaudeTagSettingSource or null`

      The settings level `guest_policy` comes from.

    - `instructions: array of BetaClaudeTagSettingSource`

      Every settings level that contributes text to `instructions`, broadest first, in the order their text is joined. Empty when none does.

      - `BetaClaudeTagSlackChannelSettingSource object`

        The value comes from the addressed Slack channel itself.

      - `BetaClaudeTagSlackWorkspaceSettingSource object`

        The value comes from a Slack workspace of the organization.

      - `BetaClaudeTagSlackParentChannelSettingSource object`

        The value comes from the channel that a code channel was started from. A parent channel contributes `instructions` and `environment_id` only.

      - `BetaClaudeTagSlackDefaultSettingSource object`

        The value comes from the organization's Slack defaults, which have no identifier.

      - `BetaClaudeTagDefaultSettingSource object`

        No settings level sets a value, and the built-in default applies.

      - `BetaClaudeTagSlackGridChannelSettingSource object`

        The value comes from the addressed channel as it is set up under another workspace of its Enterprise Grid: a channel shared across the Grid keeps one Slack channel identifier in every workspace that sees it.

    - `model: BetaClaudeTagSettingSource or null`

      The settings level `model` comes from.

    - `reply_mode: BetaClaudeTagSettingSource or null`

      The settings level `reply_mode` comes from: the channel, when it stores one. With `include_inherited=true` and no stored mode, the source is `default`.

  - `updated_at: string`

    Time Claude Tag's record of the channel last changed. It moves on every change to a setting, and can also move when data that no response exposes changes. A later value therefore means the channel should be read again, not necessarily that a setting changed. Attaching or detaching a Bundle does not by itself move it.

    format: date-time

- `next_page: string or null`

  Cursor for the next page. Null on the last page.
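
The two resolution rules described for `settings` (the nearest level decides for most settings, while `instructions` add up) can be pictured with this rough model. It is an illustration, not the service's implementation: the helper names are hypothetical, and the three-level order (Slack defaults, workspace, channel) is a simplification.

```bash
# Hypothetical model. Arguments are the values stored at each level,
# broadest first; an empty argument stands for null (not set).

# enabled, environment_id, guest_policy, model: the nearest set value wins.
nearest_wins() {
  local level value=''
  for level in "$@"; do
    if [ -n "$level" ]; then value=$level; fi
  done
  printf '%s\n' "$value"
}

# instructions: every set value is kept, broadest first.
join_instructions() {
  local level
  for level in "$@"; do
    if [ -n "$level" ]; then printf '%s\n' "$level"; fi
  done
}

# Order: Slack defaults, workspace, channel.
nearest_wins 'true' 'false' ''   # prints: false
join_instructions 'Be brief.' '' 'Cite the ticket.'
```

In the first call the channel sets nothing, so the workspace value applies.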

#### Errors

Any method can also return the general [HTTP errors](https://platform.claude.com/docs/en/api/errors?sdk=http).

Each code below is the value of `error.details.error_code` in the response body.

- `api_key_scope_missing` (HTTP status 403)

  The API key lacks the scope the request needs: `read:claude_tag` for a read, `write:claude_tag` for a change.

- `claude_tag_writes_not_enabled` (HTTP status 403)

  Changes through the Claude Tag API are not enabled for the organization.

- `compliance_configuration_restricted` (HTTP status 403)

  The organization's compliance configuration does not let Claude Tag store anything new.

- `organization_level_scoped_api_key_required` (HTTP status 403)

  The credential is not a scoped API key that is bound at the organization level.
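
Since all four codes share HTTP status 403, a client may want to branch on `error_code` rather than on the status. A minimal sketch follows; `explain_error` and its messages are hypothetical, and the sample body is trimmed to the `error.details.error_code` path.

```bash
# Hypothetical helper: read an error body on stdin and print a hint.
explain_error() {
  local code
  code=$(sed -n 's/.*"error_code"[[:space:]]*:[[:space:]]*"\([^"]*\)".*/\1/p')
  case $code in
    api_key_scope_missing)
      echo 'Key needs read:claude_tag for reads or write:claude_tag for changes.' ;;
    claude_tag_writes_not_enabled)
      echo 'Changes are not enabled for this organization.' ;;
    compliance_configuration_restricted)
      echo 'Compliance configuration blocks storing anything new.' ;;
    organization_level_scoped_api_key_required)
      echo 'Use a scoped API key bound at the organization level.' ;;
    *)
      echo "Unhandled error code: ${code:-none}" ;;
  esac
}

# Trimmed sample body; real responses may carry more fields.
printf '%s\n' '{"error":{"details":{"error_code":"api_key_scope_missing"}}}' | explain_error
```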

#### Example

```bash
curl -G https://api.anthropic.com/v1/organizations/claude_tag/slack_channels \
    -H 'anthropic-version: 2026-10-21' \
    -H 'anthropic-beta: experimental-claude-tag-2026-10-21' \
    -H "Authorization: Bearer $ANTHROPIC_API_KEY" \
    -d 'slack_workspace_id=slack_workspace_id'
```

##### Response (200)

```json
{
  "data": [
    {
      "id": "id",
      "created_at": "2019-12-27T18:11:19.117Z",
      "settings": {
        "enabled": true,
        "environment_id": "environment_id",
        "guest_policy": {
          "type": "allow"
        },
        "instructions": "instructions",
        "model": "model",
        "reply_mode": {
          "type": "automatic"
        }
      },
      "slack": {
        "channel_id": "C0456EFGH",
        "workspace_id": "T0123ABCD"
      },
      "sources": {
        "enabled": {
          "slack_channel_id": "slack_channel_id",
          "type": "slack_channel"
        },
        "environment_id": {
          "slack_channel_id": "slack_channel_id",
          "type": "slack_channel"
        },
        "guest_policy": {
          "slack_channel_id": "slack_channel_id",
          "type": "slack_channel"
        },
        "instructions": [
          {
            "slack_channel_id": "slack_channel_id",
            "type": "slack_channel"
          }
        ],
        "model": {
          "slack_channel_id": "slack_channel_id",
          "type": "slack_channel"
        },
        "reply_mode": {
          "slack_channel_id": "slack_channel_id",
          "type": "slack_channel"
        }
      },
      "type": "slack_channel",
      "updated_at": "2019-12-27T18:11:19.117Z"
    }
  ],
  "next_page": "next_page"
}
```

### Get Slack Channel

**GET** `/v1/organizations/claude_tag/slack_channels/{id}`

Get one Slack channel and its settings. By default, `settings` holds what the channel itself stores: a null setting is not set on the channel and is inherited. With `include_inherited=true`, `settings` holds what applies in the channel once the settings levels above it are taken into account, and the request fails with 503 rather than resolve against a settings level that could not be read. Either way, `sources` names the settings level each value comes from, so tell the channel's own values from inherited ones by their source, not by whether they are null.
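
Reading the settings that apply in a channel could look like this sketch. The function name `get_effective_settings` is hypothetical.

```bash
# Hypothetical helper: fetch a channel with inherited settings resolved.
# Usage: get_effective_settings <slch_ id>
get_effective_settings() {
  # -f fails on an HTTP error.
  curl -sS -f -G "https://api.anthropic.com/v1/organizations/claude_tag/slack_channels/$1" \
      -H 'anthropic-version: 2026-10-21' \
      -H 'anthropic-beta: experimental-claude-tag-2026-10-21' \
      -H "Authorization: Bearer $ANTHROPIC_API_KEY" \
      -d 'include_inherited=true'
}
```

Where `jq` is installed, `get_effective_settings "$ID" | jq -r '.sources.model.type'` shows the source of `model`: `slack_channel` marks the channel's own value.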

#### Path parameters

- `id: string`

  The channel's identifier, starting with `slch_`.

#### Query parameters

- `include_inherited: optional boolean`

  When `true`, `settings` holds what applies in the channel once the settings levels above it are taken into account, and every member of `sources` names the level a value comes from. When `false` or left out, `settings` holds what the channel itself stores.

#### Headers

- `"anthropic-version": optional string`

  The version of the Claude API you want to use.

  Read more about versioning and our version history [here](https://platform.claude.com/docs/en/api/versioning?sdk=http).

- `"anthropic-beta": optional array of AnthropicBeta`

  This endpoint is in beta: requests must send `experimental-claude-tag-2026-10-21` in this header.

  - `string`

  - `"computer-use-2024-10-22"`

  - `"computer-use-2025-01-24"`

  - `"output-128k-2025-02-19"`

  - `"mcp-client-2025-04-04"`

  - `"mcp-client-2025-11-20"`

  - `"dev-full-thinking-2025-05-14"`

  - `"interleaved-thinking-2025-05-14"`

  - `"code-execution-2025-05-22"`

  - `"context-1m-2025-08-07"`

  - `"context-management-2025-06-27"`

  - `"model-context-window-exceeded-2025-08-26"`

  - `"fast-mode-2026-02-01"`

  - `"output-300k-2026-03-24"`

  - `"user-profiles-2026-03-24"`

  - `"user-profiles-2026-08-18"`

  - `"user-profiles-2026-09-04"`

  - `"advisor-tool-2026-03-01"`

  - `"managed-agents-2026-04-01"`

  - `"dreaming-2026-04-21"`

  - `"thinking-token-count-2026-05-13"`

  - `"server-side-fallback-2026-06-01"`

  - `"server-side-fallback-2026-07-01"`

  - `"fallback-credit-2026-06-01"`

  - `"fallback-credit-2026-07-01"`

  - `"agent-memory-2026-07-22"`

  - `"mid-conversation-tool-changes-2026-07-01"`

  - `"compact-2026-01-12"`

  - `"computer-use-2025-11-24"`

  - `"mcp-tunnels-2026-06-22"`

  - `"structured-outputs-2025-11-13"`

  - `"task-budgets-2026-03-13"`

  - `"thinking-display-updates-2026-08-18"`

  - `"mid-conversation-output-config-2026-07-01"`

  - `"thinking-binding-controls-2026-08-01"`

  - `"mid-conversation-system-clear-at-2026-08-21"`

  - `"compact-2026-09-04"`

  - `"inline-tools-2026-09-15"`

  - `"mcp-client-2026-09-15"`

  - `"ce-plugins-2026-09-01"`

  - `"spend-limit-reads-2026-09-26"`

  - `"telemetry-destinations-2026-08-11"`

  - `"webhooks-2026-10-07"`

  - `"admin-user-sign-out-2026-10-08"`

  - `"message-threads-2026-08-12"`

  - `"analytics-usage-cost-2026-08-24"`

  - `"experimental-claude-tag-2026-10-21"`

  - `"admin-ip-allowlist-2026-10-22"`

  - `"ce-claude-code-managed-settings-2026-10-06"`

  - `"ce-connectors-2026-09-16"`

  - `"ce-project-tags-2026-10-09"`

  - `"efs-2026-10-01"`

  - `"google-managed-data-controls-2026-09-01"`

  - `"mcp-client-2026-11-21"`

  - `"platform-efs-attestation-2026-11-05"`

  - `"resumption-2026-10-08"`

  - `"thinking-display-titles-2026-12-01"`

  - `"user-profiles-billing-2026-10-01"`

#### Returns

- `BetaClaudeTagSlackChannel object`

  A Slack channel set up for Claude Tag, with the settings it stores or, with `include_inherited`, the settings that apply in it.

  - `type: "slack_channel"`

  - `id: string`

    The channel's identifier, starting with `slch_`. It stays the same for as long as the channel is set up, with one exception: a channel that is not configured can get a new one. A channel that is removed and set up again also gets a new one. From then on the old identifier returns 404; look the channel up by its Slack identifiers to find the new one.

  - `created_at: string`

    Time the channel was set up, by whichever route. It stays the same for as long as `id` does.

    format: date-time

  - `settings: BetaClaudeTagSettings`

    What the channel itself stores or, with `include_inherited`, what applies in it. `sources` names the level each value comes from.

    - `enabled: boolean or null`

      Whether Claude is on. The nearest settings level that sets it decides.

    - `environment_id: string or null`

      Where Claude's sessions run: the identifier of an environment, starting with `env_`, or of a self-hosted runner pool, starting with `ccpool_`. The nearest settings level that sets it decides.

    - `guest_policy: BetaClaudeTagGuestPolicy or null`

      What Claude does in a channel while a Slack guest is in it. The nearest settings level that sets it decides.

      - `BetaClaudeTagGuestPolicyAllow object`

        Claude answers in the channel.

        - `type: "allow"`

      - `BetaClaudeTagGuestPolicyRestrict object`

        Claude does not answer in the channel.

        - `type: "restrict"`

      - `BetaClaudeTagGuestPolicyChannelOnly object`

        Claude answers with only the Bundles attached to the channel itself.

        - `type: "channel_only"`

    - `instructions: string or null`

      Instructions for Claude. Instructions add up: the text from every settings level that sets them is joined, broadest level first.

    - `model: string or null`

      The model Claude uses: a model identifier or the name of a model line. The nearest settings level that sets it decides. When none does, Claude uses the product's default model.

    - `reply_mode: BetaClaudeTagReplyMode or null`

      How Claude takes part in the channel. Only a channel stores a reply mode, and no settings level passes one on, so it is always null on a workspace. Null on a channel means the channel stores none yet: Claude then follows the reply mode chosen in Slack, or `automatic` if none was chosen. A stored reply mode can be changed but never cleared.

      - `BetaClaudeTagReplyModeAutomatic object`

        Claude reads along and joins in when it can help, and pauses on its own in quiet or busy channels.

        - `type: "automatic"`

      - `BetaClaudeTagReplyModeMentionOnly object`

        Claude replies only when it is @-mentioned.

        - `type: "mention_only"`

      - `BetaClaudeTagReplyModeAlwaysAwake object`

        Like `automatic`, but Claude never pauses on its own. Available where it is enabled for the channel.

        - `type: "always_awake"`

      - `BetaClaudeTagReplyModeThread object`

        Every new top-level message in the channel gets its own reply from Claude, in a thread under it. Available where it is enabled for the channel, and only once Claude has been used in the channel.

        - `type: "thread"`

  - `slack: BetaClaudeTagSlackChannelIdentifiers`

    Slack's own identifiers for the channel.

    - `channel_id: string`

      Slack's identifier for the channel, starting with `C` or `G`, such as `C0456EFGH`.

      minLength: 2, maxLength: 32

    - `workspace_id: string`

      Slack's identifier for the workspace the channel is in, starting with `T`, such as `T0123ABCD`.

      minLength: 2, maxLength: 32

  - `sources: BetaClaudeTagSettingSources`

    For each setting, the settings level its value in `settings` comes from.

    - `enabled: BetaClaudeTagSettingSource or null`

      The settings level `enabled` comes from.

      - `BetaClaudeTagSlackChannelSettingSource object`

        The value comes from the addressed Slack channel itself.

        - `type: "slack_channel"`

        - `slack_channel_id: string`

          The channel's identifier, starting with `slch_`.

      - `BetaClaudeTagSlackWorkspaceSettingSource object`

        The value comes from a Slack workspace of the organization.

        - `type: "slack_workspace"`

        - `slack_workspace_id: string`

          The workspace's identifier, starting with `slws_`.

      - `BetaClaudeTagSlackParentChannelSettingSource object`

        The value comes from the channel that a code channel was started from. A parent channel contributes `instructions` and `environment_id` only.

        - `type: "slack_parent_channel"`

        - `slack_channel_id: string`

          The parent channel's identifier, starting with `slch_`.

      - `BetaClaudeTagSlackDefaultSettingSource object`

        The value comes from the organization's Slack defaults, which have no identifier.

        - `type: "slack_default"`

      - `BetaClaudeTagDefaultSettingSource object`

        No settings level sets a value, and the built-in default applies.

        - `type: "default"`

      - `BetaClaudeTagSlackGridChannelSettingSource object`

        The value comes from the addressed channel as it is set up under another workspace of its Enterprise Grid: a channel shared across the Grid keeps one Slack channel identifier in every workspace that sees it.

        - `type: "slack_grid_channel"`

        - `slack: BetaClaudeTagSlackChannelIdentifiers`

          Slack's own identifiers for the channel under that other workspace.

    - `environment_id: BetaClaudeTagSettingSource or null`

      The settings level `environment_id` comes from.

    - `guest_policy: BetaClaudeTagSettingSource or null`

      The settings level `guest_policy` comes from.

    - `instructions: array of BetaClaudeTagSettingSource`

      Every settings level that contributes text to `instructions`, broadest first, in the order their text is joined. Empty when none does.

      - `BetaClaudeTagSlackChannelSettingSource object`

        The value comes from the addressed Slack channel itself.

      - `BetaClaudeTagSlackWorkspaceSettingSource object`

        The value comes from a Slack workspace of the organization.

      - `BetaClaudeTagSlackParentChannelSettingSource object`

        The value comes from the channel that a code channel was started from. A parent channel contributes `instructions` and `environment_id` only.

      - `BetaClaudeTagSlackDefaultSettingSource object`

        The value comes from the organization's Slack defaults, which have no identifier.

      - `BetaClaudeTagDefaultSettingSource object`

        No settings level sets a value, and the built-in default applies.

      - `BetaClaudeTagSlackGridChannelSettingSource object`

        The value comes from the addressed channel as it is set up under another workspace of its Enterprise Grid: a channel shared across the Grid keeps one Slack channel identifier in every workspace that sees it.

    - `model: BetaClaudeTagSettingSource or null`

      The settings level `model` comes from.

    - `reply_mode: BetaClaudeTagSettingSource or null`

      The settings level `reply_mode` comes from: the channel, when it stores one. With `include_inherited=true` and no stored mode, the source is `default`.

  - `updated_at: string`

    Time Claude Tag's record of the channel last changed. It moves on every change to a setting, and can also move when data that no response exposes changes. A later value therefore means the channel should be read again, not necessarily that a setting changed. Attaching or detaching a Bundle does not by itself move it.

    format: date-time

#### Errors

Any method can also return the general [HTTP errors](https://platform.claude.com/docs/en/api/errors?sdk=http).

Each code below is the value of `error.details.error_code` in the response body.

- `api_key_scope_missing` (HTTP status 403)

  The API key lacks the scope the request needs: `read:claude_tag` for a read, `write:claude_tag` for a change.

- `claude_tag_writes_not_enabled` (HTTP status 403)

  Changes through the Claude Tag API are not enabled for the organization.

- `compliance_configuration_restricted` (HTTP status 403)

  The organization's compliance configuration does not let Claude Tag store anything new.

- `organization_level_scoped_api_key_required` (HTTP status 403)

  The credential is not a scoped API key that is bound at the organization level.

#### Example

```bash
curl "https://api.anthropic.com/v1/organizations/claude_tag/slack_channels/$ID" \
    -H 'anthropic-version: 2026-10-21' \
    -H 'anthropic-beta: experimental-claude-tag-2026-10-21' \
    -H "Authorization: Bearer $ANTHROPIC_API_KEY"
```

##### Response (200)

```json
{
  "id": "id",
  "created_at": "2019-12-27T18:11:19.117Z",
  "settings": {
    "enabled": true,
    "environment_id": "environment_id",
    "guest_policy": {
      "type": "allow"
    },
    "instructions": "instructions",
    "model": "model",
    "reply_mode": {
      "type": "automatic"
    }
  },
  "slack": {
    "channel_id": "C0456EFGH",
    "workspace_id": "T0123ABCD"
  },
  "sources": {
    "enabled": {
      "slack_channel_id": "slack_channel_id",
      "type": "slack_channel"
    },
    "environment_id": {
      "slack_channel_id": "slack_channel_id",
      "type": "slack_channel"
    },
    "guest_policy": {
      "slack_channel_id": "slack_channel_id",
      "type": "slack_channel"
    },
    "instructions": [
      {
        "slack_channel_id": "slack_channel_id",
        "type": "slack_channel"
      }
    ],
    "model": {
      "slack_channel_id": "slack_channel_id",
      "type": "slack_channel"
    },
    "reply_mode": {
      "slack_channel_id": "slack_channel_id",
      "type": "slack_channel"
    }
  },
  "type": "slack_channel",
  "updated_at": "2019-12-27T18:11:19.117Z"
}
```

### Update Slack Channel

**POST** `/v1/organizations/claude_tag/slack_channels/{id}`

Change the settings a Slack channel stores. The update is partial: a setting left out is unchanged, and a setting sent as null is cleared, so the channel inherits it. The exception is `reply_mode`, which null never clears. If any value is refused, no setting in the request is stored. A request for a group direct message returns 400, because it takes no settings.
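
A partial update that sets one value and clears another might be sent as follows. The function name `update_channel` is hypothetical.

```bash
# Hypothetical helper. Usage: update_channel <slch_ id> <json body>
update_channel() {
  # -d makes this a POST.
  curl -sS "https://api.anthropic.com/v1/organizations/claude_tag/slack_channels/$1" \
      -H 'content-type: application/json' \
      -H 'anthropic-version: 2026-10-21' \
      -H 'anthropic-beta: experimental-claude-tag-2026-10-21' \
      -H "Authorization: Bearer $ANTHROPIC_API_KEY" \
      -d "$2"
}

# Turns Claude on, clears model so the channel inherits it,
# and leaves every omitted setting unchanged.
body='{"settings": {"enabled": true, "model": null}}'
```

Calling `update_channel "$ID" "$body"` needs a key with the `write:claude_tag` scope.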

#### Path parameters

- `id: string`

  The channel's identifier, starting with `slch_`.

#### Headers

- `"anthropic-version": optional string`

  The version of the Claude API you want to use.

  Read more about versioning and our version history [here](https://platform.claude.com/docs/en/api/versioning?sdk=http).

- `"anthropic-beta": optional array of AnthropicBeta`

  This endpoint is in beta: requests must send `experimental-claude-tag-2026-10-21` in this header.

  - `string`

  - `"computer-use-2024-10-22"`

  - `"computer-use-2025-01-24"`

  - `"output-128k-2025-02-19"`

  - `"mcp-client-2025-04-04"`

  - `"mcp-client-2025-11-20"`

  - `"dev-full-thinking-2025-05-14"`

  - `"interleaved-thinking-2025-05-14"`

  - `"code-execution-2025-05-22"`

  - `"context-1m-2025-08-07"`

  - `"context-management-2025-06-27"`

  - `"model-context-window-exceeded-2025-08-26"`

  - `"fast-mode-2026-02-01"`

  - `"output-300k-2026-03-24"`

  - `"user-profiles-2026-03-24"`

  - `"user-profiles-2026-08-18"`

  - `"user-profiles-2026-09-04"`

  - `"advisor-tool-2026-03-01"`

  - `"managed-agents-2026-04-01"`

  - `"dreaming-2026-04-21"`

  - `"thinking-token-count-2026-05-13"`

  - `"server-side-fallback-2026-06-01"`

  - `"server-side-fallback-2026-07-01"`

  - `"fallback-credit-2026-06-01"`

  - `"fallback-credit-2026-07-01"`

  - `"agent-memory-2026-07-22"`

  - `"mid-conversation-tool-changes-2026-07-01"`

  - `"compact-2026-01-12"`

  - `"computer-use-2025-11-24"`

  - `"mcp-tunnels-2026-06-22"`

  - `"structured-outputs-2025-11-13"`

  - `"task-budgets-2026-03-13"`

  - `"thinking-display-updates-2026-08-18"`

  - `"mid-conversation-output-config-2026-07-01"`

  - `"thinking-binding-controls-2026-08-01"`

  - `"mid-conversation-system-clear-at-2026-08-21"`

  - `"compact-2026-09-04"`

  - `"inline-tools-2026-09-15"`

  - `"mcp-client-2026-09-15"`

  - `"ce-plugins-2026-09-01"`

  - `"spend-limit-reads-2026-09-26"`

  - `"telemetry-destinations-2026-08-11"`

  - `"webhooks-2026-10-07"`

  - `"admin-user-sign-out-2026-10-08"`

  - `"message-threads-2026-08-12"`

  - `"analytics-usage-cost-2026-08-24"`

  - `"experimental-claude-tag-2026-10-21"`

  - `"admin-ip-allowlist-2026-10-22"`

  - `"ce-claude-code-managed-settings-2026-10-06"`

  - `"ce-connectors-2026-09-16"`

  - `"ce-project-tags-2026-10-09"`

  - `"efs-2026-10-01"`

  - `"google-managed-data-controls-2026-09-01"`

  - `"mcp-client-2026-11-21"`

  - `"platform-efs-attestation-2026-11-05"`

  - `"resumption-2026-10-08"`

  - `"thinking-display-titles-2026-12-01"`

  - `"user-profiles-billing-2026-10-01"`

#### Body parameters

- `settings: BetaClaudeTagSettingsUpdate`

  The settings to change.

  - `enabled: optional boolean or null`

    Whether Claude is on. `true` on a channel turns Claude on in it even when its workspace stores `false`. Null clears it.

  - `environment_id: optional string or null`

    The environment Claude's sessions run in: the identifier of an active environment of the organization, starting with `env_`, or of a self-hosted runner pool of the organization that every member may use, starting with `ccpool_`. Null clears it.

    minLength: 1, maxLength: 64

  - `guest_policy: optional BetaClaudeTagGuestPolicy or null`

    What Claude does in a channel while a Slack guest is in it. Null clears it.

    - `BetaClaudeTagGuestPolicyAllow object`

      Claude answers in the channel.

      - `type: "allow"`

    - `BetaClaudeTagGuestPolicyRestrict object`

      Claude does not answer in the channel.

      - `type: "restrict"`

    - `BetaClaudeTagGuestPolicyChannelOnly object`

      Claude answers with only the Bundles attached to the channel itself.

      - `type: "channel_only"`

  - `instructions: optional string or null`

    Instructions for Claude, up to 8,192 characters after leading and trailing white space is trimmed. Null or blank text clears them.

  - `model: optional string or null`

    The model Claude uses: the identifier of a model, or the name of a model line, that the organization is entitled to for Claude Tag. Null clears it.

    minLength: 1, maxLength: 128

  - `reply_mode: optional BetaClaudeTagReplyMode or null`

    How Claude takes part in the channel: `automatic`, `mention_only`, `always_awake` or `thread`. Only a channel takes a reply mode: a workspace update that sends a value is refused, and one that sends null changes nothing. A stored reply mode can be changed but never cleared, so null changes nothing on a channel that stores none and is refused on a channel that stores one. To get Claude's default behavior, send `automatic`.

    - `BetaClaudeTagReplyModeAutomatic object`

      Claude reads along and joins in when it can help, and pauses on its own in quiet or busy channels.

      - `type: "automatic"`

    - `BetaClaudeTagReplyModeMentionOnly object`

      Claude replies only when it is @-mentioned.

      - `type: "mention_only"`

    - `BetaClaudeTagReplyModeAlwaysAwake object`

      Like `automatic`, but Claude never pauses on its own. Available where it is enabled for the channel.

      - `type: "always_awake"`

    - `BetaClaudeTagReplyModeThread object`

      Every new top-level message in the channel gets its own reply from Claude, in a thread under it. Available where it is enabled for the channel, and only once Claude has been used in the channel.

      - `type: "thread"`
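
Since null cannot reset a stored reply mode, a client could map a reset to `automatic` when it builds the request body. In this sketch the function name `reply_mode_body` and its `default` keyword are hypothetical and are not part of the API.

```bash
# Hypothetical helper: build an update body for reply_mode.
# "default" is a local convenience keyword, not an API value.
reply_mode_body() {
  local mode=$1
  case $mode in
    default) mode=automatic ;;  # never send null to reset a stored mode
    automatic|mention_only|always_awake|thread) ;;
    *) echo "unknown reply mode: $mode" >&2; return 1 ;;
  esac
  printf '{"settings": {"reply_mode": {"type": "%s"}}}\n' "$mode"
}

reply_mode_body default
# prints: {"settings": {"reply_mode": {"type": "automatic"}}}
```

The local check only catches unknown names; `always_awake` and `thread` still depend on being enabled for the channel.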

#### Returns

- `BetaClaudeTagSlackChannel object`

  A Slack channel set up for Claude Tag, with the settings it stores or, with `include_inherited`, the settings that apply in it.

  - `type: "slack_channel"`

  - `id: string`

    The channel's identifier, starting with `slch_`. It stays the same for as long as the channel is set up, with one exception: a channel that is not configured can get a new one. A channel that is removed and set up again also gets a new one. The old identifier keeps returning 404; look the channel up by its Slack identifiers to get the new one.

  - `created_at: string`

    Time the channel was set up, by whichever route. It stays the same for as long as `id` does.

    format: date-time

  - `settings: BetaClaudeTagSettings`

    What the channel itself stores or, with `include_inherited`, what applies in it. `sources` says which.

    - `enabled: boolean or null`

      Whether Claude is on. The nearest settings level that sets it decides.

    - `environment_id: string or null`

      The environment Claude's sessions run in, starting with `env_`, or the identifier of a self-hosted runner pool, starting with `ccpool_`. The nearest settings level that sets it decides.

    - `guest_policy: BetaClaudeTagGuestPolicy or null`

      What Claude does in a channel while a Slack guest is in it. The nearest settings level that sets it decides.

      - `BetaClaudeTagGuestPolicyAllow object`

        Claude answers in the channel.

        - `type: "allow"`

      - `BetaClaudeTagGuestPolicyRestrict object`

        Claude does not answer in the channel.

        - `type: "restrict"`

      - `BetaClaudeTagGuestPolicyChannelOnly object`

        Claude answers using only the Bundles attached to the channel itself.

        - `type: "channel_only"`

    - `instructions: string or null`

      Instructions for Claude. Instructions add up: the text from every settings level that sets them is joined, broadest first.

    - `model: string or null`

      The model Claude uses: a model identifier or the name of a model line. The nearest settings level that sets it decides. When none does, Claude uses the product's default model.

    - `reply_mode: BetaClaudeTagReplyMode or null`

      How Claude takes part in the channel. Only a channel stores a reply mode, and no settings level passes one on, so it is always null on a workspace. Null on a channel means the channel stores none yet: Claude then follows the reply mode chosen in Slack or, if none was chosen, `automatic`. A stored reply mode can be changed but never cleared.

      - `BetaClaudeTagReplyModeAutomatic object`

        Claude reads along and joins in when it can help, and pauses on its own in quiet or busy channels.

        - `type: "automatic"`

      - `BetaClaudeTagReplyModeMentionOnly object`

        Claude replies only when it is @-mentioned.

        - `type: "mention_only"`

      - `BetaClaudeTagReplyModeAlwaysAwake object`

        Like `automatic`, but Claude never pauses on its own. Available where it is enabled for the channel.

        - `type: "always_awake"`

      - `BetaClaudeTagReplyModeThread object`

        Every new top-level message in the channel gets its own reply from Claude, in a thread under it. Available where it is enabled for the channel, and only once Claude has been used in the channel.

        - `type: "thread"`

  - `slack: BetaClaudeTagSlackChannelIdentifiers`

    Slack's own identifiers for the channel.

    - `channel_id: string`

      Slack's identifier for the channel, starting with `C` or `G`, such as `C0456EFGH`.

      minLength: 2, maxLength: 32

    - `workspace_id: string`

      Slack's identifier for the workspace the channel is in, starting with `T`, such as `T0123ABCD`.

      minLength: 2, maxLength: 32

  - `sources: BetaClaudeTagSettingSources`

    For each setting, the settings level its value in `settings` comes from.

    - `enabled: BetaClaudeTagSettingSource or null`

      The settings level `enabled` comes from.

      - `BetaClaudeTagSlackChannelSettingSource object`

        The value comes from the addressed Slack channel itself.

        - `type: "slack_channel"`

        - `slack_channel_id: string`

          The channel's identifier, starting with `slch_`.

      - `BetaClaudeTagSlackWorkspaceSettingSource object`

        The value comes from a Slack workspace of the organization.

        - `type: "slack_workspace"`

        - `slack_workspace_id: string`

          The workspace's identifier, starting with `slws_`.

      - `BetaClaudeTagSlackParentChannelSettingSource object`

        The value comes from the channel that a code channel was started from. A parent channel contributes `instructions` and `environment_id` only.

        - `type: "slack_parent_channel"`

        - `slack_channel_id: string`

          The parent channel's identifier, starting with `slch_`.

      - `BetaClaudeTagSlackDefaultSettingSource object`

        The value comes from the organization's Slack defaults, which have no identifier.

        - `type: "slack_default"`

      - `BetaClaudeTagDefaultSettingSource object`

        No settings level sets a value, and the built-in default applies.

        - `type: "default"`

      - `BetaClaudeTagSlackGridChannelSettingSource object`

        The value comes from the addressed channel as it is set up under another workspace of its Enterprise Grid: a channel shared across the Grid keeps one Slack channel identifier in every workspace that sees it.

        - `type: "slack_grid_channel"`

        - `slack: BetaClaudeTagSlackChannelIdentifiers`

          Slack's own identifiers for the channel under that other workspace.

    - `environment_id: BetaClaudeTagSettingSource or null`

      The settings level `environment_id` comes from.

    - `guest_policy: BetaClaudeTagSettingSource or null`

      The settings level `guest_policy` comes from.

    - `instructions: array of BetaClaudeTagSettingSource`

      Every settings level that contributes text to `instructions`, broadest first, in the order their text is joined. Empty when none does.

      - `BetaClaudeTagSlackChannelSettingSource object`

        The value comes from the addressed Slack channel itself.

      - `BetaClaudeTagSlackWorkspaceSettingSource object`

        The value comes from a Slack workspace of the organization.

      - `BetaClaudeTagSlackParentChannelSettingSource object`

        The value comes from the channel that a code channel was started from. A parent channel contributes `instructions` and `environment_id` only.

      - `BetaClaudeTagSlackDefaultSettingSource object`

        The value comes from the organization's Slack defaults, which have no identifier.

      - `BetaClaudeTagDefaultSettingSource object`

        No settings level sets a value, and the built-in default applies.

      - `BetaClaudeTagSlackGridChannelSettingSource object`

        The value comes from the addressed channel as it is set up under another workspace of its Enterprise Grid: a channel shared across the Grid keeps one Slack channel identifier in every workspace that sees it.

    - `model: BetaClaudeTagSettingSource or null`

      The settings level `model` comes from.

    - `reply_mode: BetaClaudeTagSettingSource or null`

      The settings level `reply_mode` comes from: the channel, when it stores one. With `include_inherited=true` and no stored mode, it is `default`.

  - `updated_at: string`

    Time Claude Tag's record of the channel last changed. It moves on every change to a setting, and it can also move when data that no response includes changes. A later value therefore means the channel should be read again, not that a setting changed. Attaching or detaching a Bundle does not by itself move it.

    format: date-time
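
Settings combine across levels in two ways: for most, the nearest level that sets a value decides, while `instructions` accumulate. The following minimal sketch shows both rules. The helper names are hypothetical, and it uses a simplified order of channel, workspace, then Slack defaults (parent and Grid channels are left out).

```bash
# Hypothetical helper: takes level=value pairs, nearest first. An empty value means unset.
# Prints the deciding level and its value, or "default" when no level sets one.
resolve_setting() {
  for pair in "$@"; do
    value=${pair#*=}
    if [ -n "$value" ]; then
      printf '%s %s\n' "${pair%%=*}" "$value"
      return 0
    fi
  done
  echo "default"
}

# Hypothetical helper: takes instruction texts, broadest first, and skips unset levels.
# Prints the remaining texts in that order.
join_instructions() {
  for text in "$@"; do
    if [ -n "$text" ]; then
      printf '%s\n' "$text"
    fi
  done
}

# Level order: channel, workspace, Slack defaults.
resolve_setting slack_channel= slack_workspace=false slack_default=true  # slack_workspace false
join_instructions "Be concise." "" "Answer in English."
```

An explicit `false` counts as set, so in this example the workspace's `false` wins over the broader `true`. To get the resolved values from the API itself, read with `include_inherited=true`.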

#### Errors

Any method can also return the general [HTTP errors](https://platform.claude.com/docs/en/api/errors?sdk=http).

Each code below is the value of `error.details.error_code` in the response body.

- `api_key_scope_missing` (HTTP status 403)

  The API key lacks the scope the request needs: `read:claude_tag` for a read, `write:claude_tag` for a change.

- `claude_tag_writes_not_enabled` (HTTP status 403)

  Changes through the Claude Tag API are not enabled for the organization.

- `compliance_configuration_restricted` (HTTP status 403)

  The organization's compliance configuration does not let Claude Tag store anything new.

- `organization_level_scoped_api_key_required` (HTTP status 403)

  The credential is not a scoped API key that is bound at the organization level.

- `environment_not_found` (HTTP status 404)

  `settings.environment_id` names no Environment within the organization's reach.

- `slack_channel_set_up_environment_not_found` (HTTP status 404)

  `settings.environment_id` names no Environment within the organization's reach, and the request had already set the channel up. The channel stays set up with every setting unset.

- `slack_channel_set_up_settings_conflict` (HTTP status 409)

  The request set the channel up, and something else then changed or removed the channel. None of `settings` was stored.
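
Several of these codes share an HTTP status, so a caller can branch on `error.details.error_code` instead. The following is a minimal sketch: the `next_step` helper, its labels and the suggested follow-ups are assumptions, and the sample body is abridged to the one field it reads.

```bash
# Hypothetical helper: maps an error response body to a suggested follow-up.
# Assumption: "error_code" appears once in the body. A JSON parser is safer in production.
next_step() {
  code=$(printf '%s' "$1" | tr -d ' \n' | sed -n 's/.*"error_code":"\([^"]*\)".*/\1/p')
  case $code in
    api_key_scope_missing|organization_level_scoped_api_key_required)
      echo "fix-credential" ;;
    claude_tag_writes_not_enabled|compliance_configuration_restricted)
      echo "check-organization-configuration" ;;
    environment_not_found|slack_channel_set_up_environment_not_found)
      echo "fix-environment-and-resend" ;;
    slack_channel_set_up_settings_conflict)
      # No settings were stored, and the channel may have changed or been removed.
      echo "reread-and-resend" ;;
    *)
      echo "general-error" ;;
  esac
}

# Abridged sample body.
next_step '{"error": {"details": {"error_code": "slack_channel_set_up_settings_conflict"}}}'  # reread-and-resend
```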

#### Example

```bash
curl https://api.anthropic.com/v1/organizations/claude_tag/slack_channels/$ID \
    -H 'Content-Type: application/json' \
    -H 'anthropic-version: 2026-10-21' \
    -H 'anthropic-beta: experimental-claude-tag-2026-10-21' \
    -H "Authorization: Bearer $ANTHROPIC_API_KEY" \
    -d '{
          "settings": {}
        }'
```
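
The request above sends empty `settings`. As a minimal sketch of a request that changes something, the hypothetical function below sets the reply mode to `mention_only` and clears the channel's instructions. Settings left out of the body are unchanged.

```bash
# Hypothetical helper. Usage: set_mention_only <channel id starting with slch_>
# Settings omitted from the body are unchanged.
set_mention_only() {
  # `reply_mode` is an object with a `type`; null clears `instructions`.
  curl "https://api.anthropic.com/v1/organizations/claude_tag/slack_channels/$1" \
      -H 'Content-Type: application/json' \
      -H 'anthropic-version: 2026-10-21' \
      -H 'anthropic-beta: experimental-claude-tag-2026-10-21' \
      -H "Authorization: Bearer $ANTHROPIC_API_KEY" \
      -d '{
            "settings": {
              "reply_mode": {"type": "mention_only"},
              "instructions": null
            }
          }'
}
```

Call it as `set_mention_only "$ID"`.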

##### Response (200)

```json
{
  "id": "id",
  "created_at": "2019-12-27T18:11:19.117Z",
  "settings": {
    "enabled": true,
    "environment_id": "environment_id",
    "guest_policy": {
      "type": "allow"
    },
    "instructions": "instructions",
    "model": "model",
    "reply_mode": {
      "type": "automatic"
    }
  },
  "slack": {
    "channel_id": "C0456EFGH",
    "workspace_id": "T0123ABCD"
  },
  "sources": {
    "enabled": {
      "slack_channel_id": "slack_channel_id",
      "type": "slack_channel"
    },
    "environment_id": {
      "slack_channel_id": "slack_channel_id",
      "type": "slack_channel"
    },
    "guest_policy": {
      "slack_channel_id": "slack_channel_id",
      "type": "slack_channel"
    },
    "instructions": [
      {
        "slack_channel_id": "slack_channel_id",
        "type": "slack_channel"
      }
    ],
    "model": {
      "slack_channel_id": "slack_channel_id",
      "type": "slack_channel"
    },
    "reply_mode": {
      "slack_channel_id": "slack_channel_id",
      "type": "slack_channel"
    }
  },
  "type": "slack_channel",
  "updated_at": "2019-12-27T18:11:19.117Z"
}
```

### Remove Slack Channel

**DELETE** `/v1/organizations/claude_tag/slack_channels/{id}`

Remove a Slack channel from Claude Tag. This immediately deletes the channel's stored settings and its Bundle Targets. It then deletes, in the background, the channel's sessions and their transcripts, its memory, its routines and the artifacts published from it. None of this can be restored. The channel in Slack and its messages are unchanged.

While `enabled` resolves to `true` for the channel (the value a read with `include_inherited=true` returns), the request is refused with 400 and `error.details.error_code` `slack_channel_enabled`: set `enabled` to `false` on the channel first. This guards against removing a channel in use by mistake. It is not a way to keep Claude out: the removal deletes the channel's own `enabled: false` along with its other settings, after which the channel inherits again and Claude's next use of it can set it up anew with a new identifier.

The identifier returns 404 as soon as the request returns, so a repeated removal returns 404. A group direct message returns 400, and so does a channel that holds configuration this API does not manage.
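
Removing a channel that is in use therefore takes two requests. The following minimal sketch disables the channel and removes it only if that update succeeds. The `remove_channel` name is hypothetical, and it assumes the update endpoint accepts `enabled` inside `settings`.

```bash
# Hypothetical helper. Usage: remove_channel <channel id starting with slch_>
remove_channel() {
  url="https://api.anthropic.com/v1/organizations/claude_tag/slack_channels/$1"

  # Step 1: turn Claude off so the removal is not refused with slack_channel_enabled.
  # Assumption: the update body accepts `settings.enabled`.
  # --fail makes curl exit non-zero on HTTP 400 and above, which stops the function.
  curl --fail --silent --show-error "$url" \
      -H 'Content-Type: application/json' \
      -H 'anthropic-version: 2026-10-21' \
      -H 'anthropic-beta: experimental-claude-tag-2026-10-21' \
      -H "Authorization: Bearer $ANTHROPIC_API_KEY" \
      -d '{"settings": {"enabled": false}}' > /dev/null || return 1

  # Step 2: remove the channel. This cannot be undone.
  curl --fail --silent --show-error "$url" \
      -X DELETE \
      -H 'anthropic-version: 2026-10-21' \
      -H 'anthropic-beta: experimental-claude-tag-2026-10-21' \
      -H "Authorization: Bearer $ANTHROPIC_API_KEY"
}
```

Call it as `remove_channel "$ID"`.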

#### Path parameters

- `id: string`

  The channel's identifier, starting with `slch_`.

#### Headers

- `"anthropic-version": optional string`

  The version of the Claude API you want to use.

  Read more about versioning and our version history [here](https://platform.claude.com/docs/en/api/versioning?sdk=http).

- `"anthropic-beta": optional array of AnthropicBeta`

  This endpoint is in beta: requests must send `experimental-claude-tag-2026-10-21` in this header.

  - `string`

  - `"computer-use-2024-10-22"`

  - `"computer-use-2025-01-24"`

  - `"output-128k-2025-02-19"`

  - `"mcp-client-2025-04-04"`

  - `"mcp-client-2025-11-20"`

  - `"dev-full-thinking-2025-05-14"`

  - `"interleaved-thinking-2025-05-14"`

  - `"code-execution-2025-05-22"`

  - `"context-1m-2025-08-07"`

  - `"context-management-2025-06-27"`

  - `"model-context-window-exceeded-2025-08-26"`

  - `"fast-mode-2026-02-01"`

  - `"output-300k-2026-03-24"`

  - `"user-profiles-2026-03-24"`

  - `"user-profiles-2026-08-18"`

  - `"user-profiles-2026-09-04"`

  - `"advisor-tool-2026-03-01"`

  - `"managed-agents-2026-04-01"`

  - `"dreaming-2026-04-21"`

  - `"thinking-token-count-2026-05-13"`

  - `"server-side-fallback-2026-06-01"`

  - `"server-side-fallback-2026-07-01"`

  - `"fallback-credit-2026-06-01"`

  - `"fallback-credit-2026-07-01"`

  - `"agent-memory-2026-07-22"`

  - `"mid-conversation-tool-changes-2026-07-01"`

  - `"compact-2026-01-12"`

  - `"computer-use-2025-11-24"`

  - `"mcp-tunnels-2026-06-22"`

  - `"structured-outputs-2025-11-13"`

  - `"task-budgets-2026-03-13"`

  - `"thinking-display-updates-2026-08-18"`

  - `"mid-conversation-output-config-2026-07-01"`

  - `"thinking-binding-controls-2026-08-01"`

  - `"mid-conversation-system-clear-at-2026-08-21"`

  - `"compact-2026-09-04"`

  - `"inline-tools-2026-09-15"`

  - `"mcp-client-2026-09-15"`

  - `"ce-plugins-2026-09-01"`

  - `"spend-limit-reads-2026-09-26"`

  - `"telemetry-destinations-2026-08-11"`

  - `"webhooks-2026-10-07"`

  - `"admin-user-sign-out-2026-10-08"`

  - `"message-threads-2026-08-12"`

  - `"analytics-usage-cost-2026-08-24"`

  - `"experimental-claude-tag-2026-10-21"`

  - `"admin-ip-allowlist-2026-10-22"`

  - `"ce-claude-code-managed-settings-2026-10-06"`

  - `"ce-connectors-2026-09-16"`

  - `"ce-project-tags-2026-10-09"`

  - `"efs-2026-10-01"`

  - `"google-managed-data-controls-2026-09-01"`

  - `"mcp-client-2026-11-21"`

  - `"platform-efs-attestation-2026-11-05"`

  - `"resumption-2026-10-08"`

  - `"thinking-display-titles-2026-12-01"`

  - `"user-profiles-billing-2026-10-01"`

#### Returns

- `BetaClaudeTagDeletedSlackChannel object`

  Confirms that a Slack channel was removed from Claude Tag.

  - `type: "slack_channel_deleted"`

  - `slack_channel_id: string`

    The removed channel's identifier, starting with `slch_`.

  - `id: string`

    **Deprecated**: Use `slack_channel_id` instead, which always has the same value as `id`.

    The removed channel's identifier.

#### Errors

Any method can also return the general [HTTP errors](https://platform.claude.com/docs/en/api/errors?sdk=http).

Each code below is the value of `error.details.error_code` in the response body.

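- `slack_channel_enabled` (HTTP status 400)

  `enabled` resolves to `true` for the channel. Set `enabled` to `false` on the channel first.

- `api_key_scope_missing` (HTTP status 403)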

  The API key lacks the scope the request needs: `read:claude_tag` for a read, `write:claude_tag` for a change.

- `claude_tag_writes_not_enabled` (HTTP status 403)

  Changes through the Claude Tag API are not enabled for the organization.

- `compliance_configuration_restricted` (HTTP status 403)

  The organization's compliance configuration does not let Claude Tag store anything new.

- `organization_level_scoped_api_key_required` (HTTP status 403)

  The credential is not a scoped API key that is bound at the organization level.

- `slack_channel_set_up_settings_conflict` (HTTP status 409)

  The request set the channel up, and something else then changed or removed the channel. None of `settings` was stored.

#### Example

```bash
curl https://api.anthropic.com/v1/organizations/claude_tag/slack_channels/$ID \
    -X DELETE \
    -H 'anthropic-version: 2026-10-21' \
    -H 'anthropic-beta: experimental-claude-tag-2026-10-21' \
    -H "Authorization: Bearer $ANTHROPIC_API_KEY"
```

##### Response (200)

```json
{
  "id": "id",
  "slack_channel_id": "slack_channel_id",
  "type": "slack_channel_deleted"
}
```

## Organization › Claude Tag › Slack Workspaces

### List Slack Workspaces

**GET** `/v1/organizations/claude_tag/slack_workspaces`

List the Slack workspaces the organization owns that are set up, newest first by `created_at`. Pass `slack_workspace_id` to look one workspace up by its Slack identifier: `data` then holds that workspace, or is empty when it is not set up. A workspace of a Slack Enterprise Grid the organization has connected returns 404 until it is set up.

With `include_inherited=true`, each workspace's `settings` holds what applies in it, and the request fails with 503 rather than resolving against a settings level that could not be read. A `page` cursor resumes only a request with the same `include_inherited`.
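
The `slack_workspace_id` lookup turns a Slack identifier into the `slws_` identifier that other endpoints take. The following is a minimal sketch; the `find_workspace_id` name is hypothetical, and it extracts the field with `sed` on the assumption that `data` holds at most one workspace.

```bash
# Hypothetical helper. Usage: find_workspace_id <Slack workspace id, such as T0123ABCD>
# Prints the slws_ identifier, prints nothing when `data` is empty,
# and returns 1 on an HTTP error such as 404.
find_workspace_id() {
  # --get moves the encoded data into the query string.
  body=$(curl --fail --silent --show-error --get \
      https://api.anthropic.com/v1/organizations/claude_tag/slack_workspaces \
      --data-urlencode "slack_workspace_id=$1" \
      -H 'anthropic-version: 2026-10-21' \
      -H 'anthropic-beta: experimental-claude-tag-2026-10-21' \
      -H "Authorization: Bearer $ANTHROPIC_API_KEY") || return 1

  # Assumption: `data` holds at most one workspace, so there is at most one "id".
  printf '%s' "$body" | tr -d ' \n' | sed -n 's/.*"id":"\(slws_[^"]*\)".*/\1/p'
}
```

Call it as `find_workspace_id T0123ABCD`.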

#### Query parameters

- `include_inherited: optional boolean`

  When `true`, `settings` holds what applies in each workspace once the organization's Slack defaults are taken into account, and every member of `sources` names the level a value comes from. When `false` or left out, `settings` holds what each workspace itself stores.

- `limit: optional number`

  Number of items to return per page, between 1 and 100. Defaults to 20.

  format: int32, maximum: 100

- `page: optional string`

  Opaque cursor from a previous response's `next_page`.

- `slack_workspace_id: optional string`

  Slack's identifier for one workspace: the workspace object's `slack.workspace_id`, not its `id`. When it is set, `data` holds that workspace alone, or nothing when the workspace is not set up.
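
To read every workspace, pass each response's `next_page` back as `page` until it is null, sending the same `include_inherited` each time. The following is a minimal sketch; the `list_all_workspaces` name is hypothetical, and it reads the cursor with `jq`.

```bash
# Hypothetical helper. Usage: list_all_workspaces <true|false>
# Prints the response body of each page in order.
list_all_workspaces() {
  include_inherited=$1
  page=""
  while :; do
    # The first request sends no cursor; later requests send the previous next_page.
    if [ -n "$page" ]; then
      set -- --data-urlencode "page=$page"
    else
      set --
    fi

    body=$(curl --fail --silent --show-error --get \
        https://api.anthropic.com/v1/organizations/claude_tag/slack_workspaces \
        --data-urlencode "include_inherited=$include_inherited" \
        --data-urlencode "limit=100" \
        "$@" \
        -H 'anthropic-version: 2026-10-21' \
        -H 'anthropic-beta: experimental-claude-tag-2026-10-21' \
        -H "Authorization: Bearer $ANTHROPIC_API_KEY") || return 1
    printf '%s\n' "$body"

    # A null next_page gives no output, so `page` is empty on the last page.
    page=$(printf '%s' "$body" | jq -r '.next_page // empty')
    [ -n "$page" ] || break
  done
}
```

Call it as `list_all_workspaces true`.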

#### Headers

- `"anthropic-version": optional string`

  The version of the Claude API you want to use.

  Read more about versioning and our version history [here](https://platform.claude.com/docs/en/api/versioning?sdk=http).

- `"anthropic-beta": optional array of AnthropicBeta`

  This endpoint is in beta: requests must send `experimental-claude-tag-2026-10-21` in this header.

  - `string`

  - `"computer-use-2024-10-22"`

  - `"computer-use-2025-01-24"`

  - `"output-128k-2025-02-19"`

  - `"mcp-client-2025-04-04"`

  - `"mcp-client-2025-11-20"`

  - `"dev-full-thinking-2025-05-14"`

  - `"interleaved-thinking-2025-05-14"`

  - `"code-execution-2025-05-22"`

  - `"context-1m-2025-08-07"`

  - `"context-management-2025-06-27"`

  - `"model-context-window-exceeded-2025-08-26"`

  - `"fast-mode-2026-02-01"`

  - `"output-300k-2026-03-24"`

  - `"user-profiles-2026-03-24"`

  - `"user-profiles-2026-08-18"`

  - `"user-profiles-2026-09-04"`

  - `"advisor-tool-2026-03-01"`

  - `"managed-agents-2026-04-01"`

  - `"dreaming-2026-04-21"`

  - `"thinking-token-count-2026-05-13"`

  - `"server-side-fallback-2026-06-01"`

  - `"server-side-fallback-2026-07-01"`

  - `"fallback-credit-2026-06-01"`

  - `"fallback-credit-2026-07-01"`

  - `"agent-memory-2026-07-22"`

  - `"mid-conversation-tool-changes-2026-07-01"`

  - `"compact-2026-01-12"`

  - `"computer-use-2025-11-24"`

  - `"mcp-tunnels-2026-06-22"`

  - `"structured-outputs-2025-11-13"`

  - `"task-budgets-2026-03-13"`

  - `"thinking-display-updates-2026-08-18"`

  - `"mid-conversation-output-config-2026-07-01"`

  - `"thinking-binding-controls-2026-08-01"`

  - `"mid-conversation-system-clear-at-2026-08-21"`

  - `"compact-2026-09-04"`

  - `"inline-tools-2026-09-15"`

  - `"mcp-client-2026-09-15"`

  - `"ce-plugins-2026-09-01"`

  - `"spend-limit-reads-2026-09-26"`

  - `"telemetry-destinations-2026-08-11"`

  - `"webhooks-2026-10-07"`

  - `"admin-user-sign-out-2026-10-08"`

  - `"message-threads-2026-08-12"`

  - `"analytics-usage-cost-2026-08-24"`

  - `"experimental-claude-tag-2026-10-21"`

  - `"admin-ip-allowlist-2026-10-22"`

  - `"ce-claude-code-managed-settings-2026-10-06"`

  - `"ce-connectors-2026-09-16"`

  - `"ce-project-tags-2026-10-09"`

  - `"efs-2026-10-01"`

  - `"google-managed-data-controls-2026-09-01"`

  - `"mcp-client-2026-11-21"`

  - `"platform-efs-attestation-2026-11-05"`

  - `"resumption-2026-10-08"`

  - `"thinking-display-titles-2026-12-01"`

  - `"user-profiles-billing-2026-10-01"`

#### Returns

- `data: array of BetaClaudeTagSlackWorkspace`

  Workspaces on this page, newest first.

  - `type: "slack_workspace"`

  - `id: string`

    The workspace's identifier, starting with `slws_`. It stays the same for as long as the workspace is set up. A workspace that is removed and set up again gets a new one, and the old one keeps returning 404; look the workspace up by its Slack identifier to get the new one.

  - `created_at: string`

    Time the workspace was set up, by whichever route. It stays the same for as long as `id` does.

    format: date-time

  - `settings: BetaClaudeTagSettings`

    What the workspace itself stores or, with `include_inherited`, what applies in it. `sources` says which.

    - `enabled: boolean or null`

      Whether Claude is on. The nearest settings level that sets it decides.

    - `environment_id: string or null`

      The environment Claude's sessions run in, starting with `env_`, or the identifier of a self-hosted runner pool, starting with `ccpool_`. The nearest settings level that sets it decides.

    - `guest_policy: BetaClaudeTagGuestPolicy or null`

      What Claude does in a channel while a Slack guest is in it. The nearest settings level that sets it decides.

      - `BetaClaudeTagGuestPolicyAllow object`

        Claude answers in the channel.

        - `type: "allow"`

      - `BetaClaudeTagGuestPolicyRestrict object`

        Claude does not answer in the channel.

        - `type: "restrict"`

      - `BetaClaudeTagGuestPolicyChannelOnly object`

        Claude answers using only the Bundles attached to the channel itself.

        - `type: "channel_only"`

    - `instructions: string or null`

      Instructions for Claude. Instructions add up: the text from every settings level that sets them is joined, broadest first.

    - `model: string or null`

      The model Claude uses: a model identifier or the name of a model line. The nearest settings level that sets it decides. When none does, Claude uses the product's default model.

    - `reply_mode: BetaClaudeTagReplyMode or null`

      How Claude takes part in the channel. Only a channel stores a reply mode, and no settings level passes one on, so it is always null on a workspace. Null on a channel means the channel stores none yet: Claude then follows the reply mode chosen in Slack or, if none was chosen, `automatic`. A stored reply mode can be changed but never cleared.

      - `BetaClaudeTagReplyModeAutomatic object`

        Claude reads along and joins in when it can help, and pauses on its own in quiet or busy channels.

        - `type: "automatic"`

      - `BetaClaudeTagReplyModeMentionOnly object`

        Claude replies only when it is @-mentioned.

        - `type: "mention_only"`

      - `BetaClaudeTagReplyModeAlwaysAwake object`

        Like `automatic`, but Claude never pauses on its own. Available where it is enabled for the channel.

        - `type: "always_awake"`

      - `BetaClaudeTagReplyModeThread object`

        Every new top-level message in the channel gets its own reply from Claude, in a thread under it. Available where it is enabled for the channel, and only once Claude has been used in the channel.

        - `type: "thread"`

  - `slack: BetaClaudeTagSlackWorkspaceIdentifiers`

    Slack's own identifier for the workspace.

    - `workspace_id: string`

      Slack's identifier for the workspace, starting with `T`, such as `T0123ABCD`.

  - `sources: BetaClaudeTagSettingSources`

    For each setting, the settings level its value in `settings` comes from.

    - `enabled: BetaClaudeTagSettingSource or null`

      The settings level `enabled` comes from.

      - `BetaClaudeTagSlackChannelSettingSource object`

        The value comes from the addressed Slack channel itself.

        - `type: "slack_channel"`

        - `slack_channel_id: string`

          The channel's identifier, starting with `slch_`.

      - `BetaClaudeTagSlackWorkspaceSettingSource object`

        The value comes from a Slack workspace of the organization.

        - `type: "slack_workspace"`

        - `slack_workspace_id: string`

          The workspace's identifier, starting with `slws_`.

      - `BetaClaudeTagSlackParentChannelSettingSource object`

        The value comes from the channel that a code channel was started from. A parent channel contributes `instructions` and `environment_id` only.

        - `type: "slack_parent_channel"`

        - `slack_channel_id: string`

          The parent channel's identifier, starting with `slch_`.

      - `BetaClaudeTagSlackDefaultSettingSource object`

        The value comes from the organization's Slack defaults, which have no identifier.

        - `type: "slack_default"`

      - `BetaClaudeTagDefaultSettingSource object`

        No settings level sets a value, and the built-in default applies.

        - `type: "default"`

      - `BetaClaudeTagSlackGridChannelSettingSource object`

        The value comes from the addressed channel as it is set up under another workspace of its Enterprise Grid: a channel shared across the Grid keeps one Slack channel identifier in every workspace that sees it.

        - `type: "slack_grid_channel"`

        - `slack: BetaClaudeTagSlackChannelIdentifiers`

          Slack's own identifiers for the channel under that other workspace.

          - `channel_id: string`

            Slack's identifier for the channel, starting with `C` or `G`, such as `C0456EFGH`.

            minLength: 2, maxLength: 32

          - `workspace_id: string`

            Slack's identifier for the workspace the channel is in, starting with `T`, such as `T0123ABCD`.

            minLength: 2, maxLength: 32

    - `environment_id: BetaClaudeTagSettingSource or null`

      The settings level `environment_id` comes from.

    - `guest_policy: BetaClaudeTagSettingSource or null`

      The settings level `guest_policy` comes from.

    - `instructions: array of BetaClaudeTagSettingSource`

      Every settings level that contributes text to `instructions`, broadest first, in the order their text is joined. Empty when none does.

      - `BetaClaudeTagSlackChannelSettingSource object`

        The value comes from the addressed Slack channel itself.

      - `BetaClaudeTagSlackWorkspaceSettingSource object`

        The value comes from a Slack workspace of the organization.

      - `BetaClaudeTagSlackParentChannelSettingSource object`

        The value comes from the channel that a code channel was started from. A parent channel contributes `instructions` and `environment_id` only.

      - `BetaClaudeTagSlackDefaultSettingSource object`

        The value comes from the organization's Slack defaults, which have no identifier.

      - `BetaClaudeTagDefaultSettingSource object`

        No settings level sets a value, and the built-in default applies.

      - `BetaClaudeTagSlackGridChannelSettingSource object`

        The value comes from the addressed channel as it is set up under another workspace of its Enterprise Grid: a channel shared across the Grid keeps one Slack channel identifier in every workspace that sees it.

    - `model: BetaClaudeTagSettingSource or null`

      The settings level `model` comes from.

    - `reply_mode: BetaClaudeTagSettingSource or null`

      The settings level `reply_mode` comes from: the channel, when it stores one. With `include_inherited=true` and no stored mode, it is `default`.

  - `updated_at: string`

    Time Claude Tag's record of the workspace last changed. It moves on every change to a setting, and it can also move when data that no response includes changes. A later value therefore means the workspace should be read again, not that a setting changed. Attaching or detaching a Bundle does not by itself move it.

    format: date-time

- `next_page: string or null`

  Cursor for the next page. Null on the last page.
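
Because `updated_at` can move without a setting changing, a caller that caches workspaces has to compare `settings` as well. The following is a minimal sketch; the `classify_change` helper, its labels and the sample values are hypothetical. It assumes both reads return what the workspace itself stores and serialize `settings` the same way.

```bash
# Hypothetical helper.
# Usage: classify_change <cached updated_at> <new updated_at> <cached settings> <new settings>
# Assumption: both reads leave include_inherited out and serialize `settings` identically.
classify_change() {
  if [ "$1" = "$2" ]; then
    # Every change to a setting moves updated_at, so an equal value means none changed.
    echo "unchanged"
  elif [ "$3" = "$4" ]; then
    # The record moved, but the visible settings did not.
    echo "record-moved-only"
  else
    echo "settings-changed"
  fi
}

# Hypothetical sample values.
classify_change 2019-12-27T18:11:19.117Z 2019-12-28T09:00:00.000Z \
    '{"enabled":true}' '{"enabled":true}'  # record-moved-only
```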

#### Errors

Any method can also return the general [HTTP errors](https://platform.claude.com/docs/en/api/errors?sdk=http).

Each code below is the value of `error.details.error_code` in the response body.

- `api_key_scope_missing` (HTTP status 403)

  The API key lacks the scope the request needs: `read:claude_tag` for a read, `write:claude_tag` for a change.

- `claude_tag_writes_not_enabled` (HTTP status 403)

  Changes through the Claude Tag API are not enabled for the organization.

- `compliance_configuration_restricted` (HTTP status 403)

  The organization's compliance configuration does not let Claude Tag store anything new.

- `organization_level_scoped_api_key_required` (HTTP status 403)

  The credential is not a scoped API key that is bound at the organization level.

#### Example

```bash
curl https://api.anthropic.com/v1/organizations/claude_tag/slack_workspaces \
    -H 'anthropic-version: 2026-10-21' \
    -H 'anthropic-beta: experimental-claude-tag-2026-10-21' \
    -H "Authorization: Bearer $ANTHROPIC_API_KEY"
```

##### Response (200)

```json
{
  "data": [
    {
      "id": "id",
      "created_at": "2019-12-27T18:11:19.117Z",
      "settings": {
        "enabled": true,
        "environment_id": "environment_id",
        "guest_policy": {
          "type": "allow"
        },
        "instructions": "instructions",
        "model": "model",
        "reply_mode": {
          "type": "automatic"
        }
      },
      "slack": {
        "workspace_id": "workspace_id"
      },
      "sources": {
        "enabled": {
          "slack_channel_id": "slack_channel_id",
          "type": "slack_channel"
        },
        "environment_id": {
          "slack_channel_id": "slack_channel_id",
          "type": "slack_channel"
        },
        "guest_policy": {
          "slack_channel_id": "slack_channel_id",
          "type": "slack_channel"
        },
        "instructions": [
          {
            "slack_channel_id": "slack_channel_id",
            "type": "slack_channel"
          }
        ],
        "model": {
          "slack_channel_id": "slack_channel_id",
          "type": "slack_channel"
        },
        "reply_mode": {
          "slack_channel_id": "slack_channel_id",
          "type": "slack_channel"
        }
      },
      "type": "slack_workspace",
      "updated_at": "2019-12-27T18:11:19.117Z"
    }
  ],
  "next_page": "next_page"
}
```

### Get Slack Workspace

**GET** `/v1/organizations/claude_tag/slack_workspaces/{id}`

Get one Slack workspace and its settings. By default, `settings` holds what the workspace itself stores: a null setting is not set on the workspace and is inherited. With `include_inherited=true`, `settings` holds what applies in the workspace once the organization's Slack defaults are taken into account, and the request fails with 503 rather than resolving against a settings level that could not be read. Either way, `sources` names the settings level each value comes from.
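
Reading the workspace both ways shows which values it stores and which it inherits. The following is a minimal sketch; the `get_workspace` and `show_both_views` names and the printed labels are hypothetical.

```bash
# Hypothetical helper. Usage: get_workspace <workspace id starting with slws_> <true|false>
# --fail makes curl exit non-zero on an HTTP error, including the 503 of an inherited read.
get_workspace() {
  curl --fail --silent --show-error --get \
      "https://api.anthropic.com/v1/organizations/claude_tag/slack_workspaces/$1" \
      --data-urlencode "include_inherited=$2" \
      -H 'anthropic-version: 2026-10-21' \
      -H 'anthropic-beta: experimental-claude-tag-2026-10-21' \
      -H "Authorization: Bearer $ANTHROPIC_API_KEY"
}

# Hypothetical helper: prints the stored view, then the resolved view.
show_both_views() {
  stored=$(get_workspace "$1" false) || return 1
  resolved=$(get_workspace "$1" true) || return 1
  printf 'stored: %s\nresolved: %s\n' "$stored" "$resolved"
}
```

Call it as `show_both_views "$ID"`. For a setting that is null in the stored view, the resolved view's `sources` names the level its value comes from.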

#### Path parameters

- `id: string`

  The workspace's identifier, starting with `slws_`.

#### Query parameters

- `include_inherited: optional boolean`

  When `true`, `settings` holds what applies in the workspace once the organization's Slack defaults are taken into account, and every member of `sources` names the level a value comes from. When `false` or left out, `settings` holds what the workspace itself stores.

#### Headers

- `"anthropic-version": optional string`

  The version of the Claude API you want to use.

  Read more about versioning and our version history [here](https://platform.claude.com/docs/en/api/versioning?sdk=http).

- `"anthropic-beta": optional array of AnthropicBeta`

  This endpoint is in beta: requests must send `experimental-claude-tag-2026-10-21` in this header.

  - `string`

  - `"computer-use-2024-10-22"`

  - `"computer-use-2025-01-24"`

  - `"output-128k-2025-02-19"`

  - `"mcp-client-2025-04-04"`

  - `"mcp-client-2025-11-20"`

  - `"dev-full-thinking-2025-05-14"`

  - `"interleaved-thinking-2025-05-14"`

  - `"code-execution-2025-05-22"`

  - `"context-1m-2025-08-07"`

  - `"context-management-2025-06-27"`

  - `"model-context-window-exceeded-2025-08-26"`

  - `"fast-mode-2026-02-01"`

  - `"output-300k-2026-03-24"`

  - `"user-profiles-2026-03-24"`

  - `"user-profiles-2026-08-18"`

  - `"user-profiles-2026-09-04"`

  - `"advisor-tool-2026-03-01"`

  - `"managed-agents-2026-04-01"`

  - `"dreaming-2026-04-21"`

  - `"thinking-token-count-2026-05-13"`

  - `"server-side-fallback-2026-06-01"`

  - `"server-side-fallback-2026-07-01"`

  - `"fallback-credit-2026-06-01"`

  - `"fallback-credit-2026-07-01"`

  - `"agent-memory-2026-07-22"`

  - `"mid-conversation-tool-changes-2026-07-01"`

  - `"compact-2026-01-12"`

  - `"computer-use-2025-11-24"`

  - `"mcp-tunnels-2026-06-22"`

  - `"structured-outputs-2025-11-13"`

  - `"task-budgets-2026-03-13"`

  - `"thinking-display-updates-2026-08-18"`

  - `"mid-conversation-output-config-2026-07-01"`

  - `"thinking-binding-controls-2026-08-01"`

  - `"mid-conversation-system-clear-at-2026-08-21"`

  - `"compact-2026-09-04"`

  - `"inline-tools-2026-09-15"`

  - `"mcp-client-2026-09-15"`

  - `"ce-plugins-2026-09-01"`

  - `"spend-limit-reads-2026-09-26"`

  - `"telemetry-destinations-2026-08-11"`

  - `"webhooks-2026-10-07"`

  - `"admin-user-sign-out-2026-10-08"`

  - `"message-threads-2026-08-12"`

  - `"analytics-usage-cost-2026-08-24"`

  - `"experimental-claude-tag-2026-10-21"`

  - `"admin-ip-allowlist-2026-10-22"`

  - `"ce-claude-code-managed-settings-2026-10-06"`

  - `"ce-connectors-2026-09-16"`

  - `"ce-project-tags-2026-10-09"`

  - `"efs-2026-10-01"`

  - `"google-managed-data-controls-2026-09-01"`

  - `"mcp-client-2026-11-21"`

  - `"platform-efs-attestation-2026-11-05"`

  - `"resumption-2026-10-08"`

  - `"thinking-display-titles-2026-12-01"`

  - `"user-profiles-billing-2026-10-01"`

#### Returns

- `BetaClaudeTagSlackWorkspace object`

  A Slack workspace the organization has connected, either directly or through its Slack Enterprise Grid. It carries the settings the workspace stores or, with `include_inherited`, the settings that apply in it.

  - `type: "slack_workspace"`

  - `id: string`

    The workspace's identifier, starting with `slws_`. It does not change while the workspace stays set up. A workspace that is removed and set up again gets a new identifier, and the old one keeps returning 404; to find the new one, look the workspace up by its Slack identifier.

  - `created_at: string`

    Time the workspace was set up, by whichever route. It stays the same for as long as `id` does.

    format: date-time

  - `settings: BetaClaudeTagSettings`

    What the workspace itself stores or, with `include_inherited`, what applies in it. `sources` names the settings level each value comes from.

    - `enabled: boolean or null`

      Whether Claude is on. The nearest settings level that sets it decides.

    - `environment_id: string or null`

      The identifier of the environment Claude's sessions run in, starting with `env_`, or of a self-hosted runner pool, starting with `ccpool_`. The nearest settings level that sets it decides.

    - `guest_policy: BetaClaudeTagGuestPolicy or null`

      What Claude does in a channel while a Slack guest is in it. The nearest settings level that sets it decides.

      - `BetaClaudeTagGuestPolicyAllow object`

        Claude answers in the channel.

        - `type: "allow"`

      - `BetaClaudeTagGuestPolicyRestrict object`

        Claude does not answer in the channel.

        - `type: "restrict"`

      - `BetaClaudeTagGuestPolicyChannelOnly object`

        Claude answers with only the Bundles attached to the channel itself.

        - `type: "channel_only"`

    - `instructions: string or null`

      Instructions for Claude. Instructions add up: the text from every settings level that sets them is joined, broadest first.

    - `model: string or null`

      The model Claude uses: a model identifier or the name of a model line. The nearest settings level that sets it decides. When none does, Claude uses the product's default model.

    - `reply_mode: BetaClaudeTagReplyMode or null`

      How Claude takes part in the channel. Only a channel stores a reply mode, and no settings level passes one on, so it is always null on a workspace. On a channel, null means the channel stores none yet: Claude then follows the reply mode chosen in Slack if there is one, and `automatic` otherwise. A stored reply mode can be changed but never cleared.

      - `BetaClaudeTagReplyModeAutomatic object`

        Claude reads along and joins in when it can help, and pauses on its own in quiet or busy channels.

        - `type: "automatic"`

      - `BetaClaudeTagReplyModeMentionOnly object`

        Claude replies only when it is @-mentioned.

        - `type: "mention_only"`

      - `BetaClaudeTagReplyModeAlwaysAwake object`

        Like `automatic`, but Claude never pauses on its own. Available where it is enabled for the channel.

        - `type: "always_awake"`

      - `BetaClaudeTagReplyModeThread object`

        Every new top-level message in the channel gets its own reply from Claude, in a thread under it. Available where it is enabled for the channel, and only once Claude has been used in the channel.

        - `type: "thread"`

  - `slack: BetaClaudeTagSlackWorkspaceIdentifiers`

    Slack's own identifier for the workspace.

    - `workspace_id: string`

      Slack's identifier for the workspace, starting with `T`, such as `T0123ABCD`.

  - `sources: BetaClaudeTagSettingSources`

    For each setting, the settings level its value in `settings` comes from.

    - `enabled: BetaClaudeTagSettingSource or null`

      The settings level `enabled` comes from.

      - `BetaClaudeTagSlackChannelSettingSource object`

        The value comes from the addressed Slack channel itself.

        - `type: "slack_channel"`

        - `slack_channel_id: string`

          The channel's identifier, starting with `slch_`.

      - `BetaClaudeTagSlackWorkspaceSettingSource object`

        The value comes from a Slack workspace of the organization.

        - `type: "slack_workspace"`

        - `slack_workspace_id: string`

          The workspace's identifier, starting with `slws_`.

      - `BetaClaudeTagSlackParentChannelSettingSource object`

        The value comes from the channel that a code channel was started from. A parent channel contributes `instructions` and `environment_id` only.

        - `type: "slack_parent_channel"`

        - `slack_channel_id: string`

          The parent channel's identifier, starting with `slch_`.

      - `BetaClaudeTagSlackDefaultSettingSource object`

        The value comes from the organization's Slack defaults, which have no identifier.

        - `type: "slack_default"`

      - `BetaClaudeTagDefaultSettingSource object`

        No settings level sets a value, and the built-in default applies.

        - `type: "default"`

      - `BetaClaudeTagSlackGridChannelSettingSource object`

        The value comes from the addressed channel as it is set up under another workspace of its Enterprise Grid: a channel shared across the Grid keeps one Slack channel identifier in every workspace that sees it.

        - `type: "slack_grid_channel"`

        - `slack: BetaClaudeTagSlackChannelIdentifiers`

          Slack's own identifiers for the channel under that other workspace.

          - `channel_id: string`

            Slack's identifier for the channel, starting with `C` or `G`, such as `C0456EFGH`.

            minLength: 2, maxLength: 32

          - `workspace_id: string`

            Slack's identifier for the workspace the channel is in, starting with `T`, such as `T0123ABCD`.

            minLength: 2, maxLength: 32

    - `environment_id: BetaClaudeTagSettingSource or null`

      The settings level `environment_id` comes from.

    - `guest_policy: BetaClaudeTagSettingSource or null`

      The settings level `guest_policy` comes from.

    - `instructions: array of BetaClaudeTagSettingSource`

      Every settings level that contributes text to `instructions`, broadest first, in the order their text is joined. Empty when none does.

      - `BetaClaudeTagSlackChannelSettingSource object`

        The value comes from the addressed Slack channel itself.

      - `BetaClaudeTagSlackWorkspaceSettingSource object`

        The value comes from a Slack workspace of the organization.

      - `BetaClaudeTagSlackParentChannelSettingSource object`

        The value comes from the channel that a code channel was started from. A parent channel contributes `instructions` and `environment_id` only.

      - `BetaClaudeTagSlackDefaultSettingSource object`

        The value comes from the organization's Slack defaults, which have no identifier.

      - `BetaClaudeTagDefaultSettingSource object`

        No settings level sets a value, and the built-in default applies.

      - `BetaClaudeTagSlackGridChannelSettingSource object`

        The value comes from the addressed channel as it is set up under another workspace of its Enterprise Grid: a channel shared across the Grid keeps one Slack channel identifier in every workspace that sees it.

    - `model: BetaClaudeTagSettingSource or null`

      The settings level `model` comes from.

    - `reply_mode: BetaClaudeTagSettingSource or null`

      The settings level `reply_mode` comes from: the channel, when it stores one. With `include_inherited=true` and no stored mode, it is `default`.

  - `updated_at: string`

    Time Claude Tag's record of the workspace last changed. It moves on every change to a setting and can also move when data that no response exposes changes, so a later value means the workspace should be read again, not necessarily that a setting changed. Attaching or detaching a Bundle does not by itself move it.

    format: date-time
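
The two inheritance rules described for `settings` can be sketched locally: most settings take the value of the nearest level that sets one, while `instructions` joins every level, with a blank line between the parts. The function names and sample values are hypothetical, and an empty string stands in for null.

```bash
# Both hypothetical helpers take one value per settings level, broadest first.
# An empty string stands in for null (not set at that level).

# Nearest level wins: print the last value that is set.
nearest_value() {
  result=""
  for value in "$@"; do
    if [ -n "$value" ]; then result=$value; fi
  done
  printf '%s\n' "$result"
}

# Instructions add up: print every value that is set, in order.
# The parts are separated by a blank line.
join_instructions() {
  sep=""
  for value in "$@"; do
    if [ -n "$value" ]; then printf '%s%s' "$sep" "$value"; sep=$'\n\n'; fi
  done
  printf '\n'
}

# Levels here: the organization's Slack defaults, then the workspace.
nearest_value 'true' 'false'        # prints false
nearest_value 'env_example' ''      # prints env_example
join_instructions 'Be polite.' 'Keep replies short.'
```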

#### Errors

Any method can also return the general [HTTP errors](https://platform.claude.com/docs/en/api/errors?sdk=http).

Each code below is the value of `error.details.error_code` in the response body.

- `api_key_scope_missing` (HTTP status 403)

  The API key lacks the scope the request needs: `read:claude_tag` for a read, `write:claude_tag` for a change.

- `claude_tag_writes_not_enabled` (HTTP status 403)

  Changes through the Claude Tag API are not enabled for the organization.

- `compliance_configuration_restricted` (HTTP status 403)

  The organization's compliance configuration does not let Claude Tag store anything new.

- `organization_level_scoped_api_key_required` (HTTP status 403)

  The credential is not a scoped API key that is bound at the organization level.
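
All four codes share HTTP status 403, so a client has to read `error.details.error_code` to tell them apart. A minimal sketch follows; the function name and the suggested actions are assumptions, and the sample body is trimmed to the one documented path.

```bash
# Hypothetical helper: read an error body on stdin and print a suggested action.
# The sed pattern is a simple text match; a JSON parser is more robust.
explain_403() {
  code=$(sed -n 's/.*"error_code": *"\([^"]*\)".*/\1/p' | head -n 1)
  case $code in
    api_key_scope_missing)
      echo 'use a key with read:claude_tag or write:claude_tag' ;;
    claude_tag_writes_not_enabled)
      echo 'changes are not enabled for this organization' ;;
    compliance_configuration_restricted)
      echo 'review the compliance configuration' ;;
    organization_level_scoped_api_key_required)
      echo 'use a scoped key bound at the organization level' ;;
    *)
      echo 'see the general HTTP errors' ;;
  esac
}

# Assumption: a trimmed body that keeps only error.details.error_code.
echo '{"error": {"details": {"error_code": "api_key_scope_missing"}}}' | explain_403
```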

#### Example

```bash
curl https://api.anthropic.com/v1/organizations/claude_tag/slack_workspaces/$ID \
    -H 'anthropic-version: 2026-10-21' \
    -H 'anthropic-beta: experimental-claude-tag-2026-10-21' \
    -H "Authorization: Bearer $ANTHROPIC_API_KEY"
```

##### Response (200)

```json
{
  "id": "id",
  "created_at": "2019-12-27T18:11:19.117Z",
  "settings": {
    "enabled": true,
    "environment_id": "environment_id",
    "guest_policy": {
      "type": "allow"
    },
    "instructions": "instructions",
    "model": "model",
    "reply_mode": {
      "type": "automatic"
    }
  },
  "slack": {
    "workspace_id": "workspace_id"
  },
  "sources": {
    "enabled": {
      "slack_channel_id": "slack_channel_id",
      "type": "slack_channel"
    },
    "environment_id": {
      "slack_channel_id": "slack_channel_id",
      "type": "slack_channel"
    },
    "guest_policy": {
      "slack_channel_id": "slack_channel_id",
      "type": "slack_channel"
    },
    "instructions": [
      {
        "slack_channel_id": "slack_channel_id",
        "type": "slack_channel"
      }
    ],
    "model": {
      "slack_channel_id": "slack_channel_id",
      "type": "slack_channel"
    },
    "reply_mode": {
      "slack_channel_id": "slack_channel_id",
      "type": "slack_channel"
    }
  },
  "type": "slack_workspace",
  "updated_at": "2019-12-27T18:11:19.117Z"
}
```

### Update Slack Workspace

**POST** `/v1/organizations/claude_tag/slack_workspaces/{id}`

Change the settings a Slack workspace stores. The update is partial: a setting left out is unchanged, and a setting sent as null is cleared, so the workspace inherits it. If any value is refused, no setting in the request is stored.
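
A minimal sketch of one request that sets a value, clears another, and leaves the rest alone. The function name is hypothetical and the choice of settings is only an illustration.

```bash
# Hypothetical helper: restrict_guests_inherit_model <workspace id>
#   guest_policy is set to restrict,
#   model is sent as null, so it is cleared and inherited,
#   every setting left out of the body is unchanged.
restrict_guests_inherit_model() {
  curl -sS --fail \
    "https://api.anthropic.com/v1/organizations/claude_tag/slack_workspaces/$1" \
    -H 'Content-Type: application/json' \
    -H 'anthropic-version: 2026-10-21' \
    -H 'anthropic-beta: experimental-claude-tag-2026-10-21' \
    -H "Authorization: Bearer $ANTHROPIC_API_KEY" \
    -d '{"settings": {"guest_policy": {"type": "restrict"}, "model": null}}'
}
```

Sending both changes in one request means they are stored together or not at all.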

#### Path parameters

- `id: string`

  The workspace's identifier, starting with `slws_`.

#### Headers

- `"anthropic-version": optional string`

  The version of the Claude API you want to use.

  Read more about versioning and our version history [here](https://platform.claude.com/docs/en/api/versioning?sdk=http).

- `"anthropic-beta": optional array of AnthropicBeta`

  This endpoint is in beta: requests must send `experimental-claude-tag-2026-10-21` in this header.

  - `string`

  - `"computer-use-2024-10-22"`

  - `"computer-use-2025-01-24"`

  - `"output-128k-2025-02-19"`

  - `"mcp-client-2025-04-04"`

  - `"mcp-client-2025-11-20"`

  - `"dev-full-thinking-2025-05-14"`

  - `"interleaved-thinking-2025-05-14"`

  - `"code-execution-2025-05-22"`

  - `"context-1m-2025-08-07"`

  - `"context-management-2025-06-27"`

  - `"model-context-window-exceeded-2025-08-26"`

  - `"fast-mode-2026-02-01"`

  - `"output-300k-2026-03-24"`

  - `"user-profiles-2026-03-24"`

  - `"user-profiles-2026-08-18"`

  - `"user-profiles-2026-09-04"`

  - `"advisor-tool-2026-03-01"`

  - `"managed-agents-2026-04-01"`

  - `"dreaming-2026-04-21"`

  - `"thinking-token-count-2026-05-13"`

  - `"server-side-fallback-2026-06-01"`

  - `"server-side-fallback-2026-07-01"`

  - `"fallback-credit-2026-06-01"`

  - `"fallback-credit-2026-07-01"`

  - `"agent-memory-2026-07-22"`

  - `"mid-conversation-tool-changes-2026-07-01"`

  - `"compact-2026-01-12"`

  - `"computer-use-2025-11-24"`

  - `"mcp-tunnels-2026-06-22"`

  - `"structured-outputs-2025-11-13"`

  - `"task-budgets-2026-03-13"`

  - `"thinking-display-updates-2026-08-18"`

  - `"mid-conversation-output-config-2026-07-01"`

  - `"thinking-binding-controls-2026-08-01"`

  - `"mid-conversation-system-clear-at-2026-08-21"`

  - `"compact-2026-09-04"`

  - `"inline-tools-2026-09-15"`

  - `"mcp-client-2026-09-15"`

  - `"ce-plugins-2026-09-01"`

  - `"spend-limit-reads-2026-09-26"`

  - `"telemetry-destinations-2026-08-11"`

  - `"webhooks-2026-10-07"`

  - `"admin-user-sign-out-2026-10-08"`

  - `"message-threads-2026-08-12"`

  - `"analytics-usage-cost-2026-08-24"`

  - `"experimental-claude-tag-2026-10-21"`

  - `"admin-ip-allowlist-2026-10-22"`

  - `"ce-claude-code-managed-settings-2026-10-06"`

  - `"ce-connectors-2026-09-16"`

  - `"ce-project-tags-2026-10-09"`

  - `"efs-2026-10-01"`

  - `"google-managed-data-controls-2026-09-01"`

  - `"mcp-client-2026-11-21"`

  - `"platform-efs-attestation-2026-11-05"`

  - `"resumption-2026-10-08"`

  - `"thinking-display-titles-2026-12-01"`

  - `"user-profiles-billing-2026-10-01"`

#### Body parameters

- `settings: BetaClaudeTagSettingsUpdate`

  The settings to change.

  - `enabled: optional boolean or null`

    Whether Claude is on. `true` on a channel turns Claude on in it even when its workspace stores `false`. Null clears it.

  - `environment_id: optional string or null`

    The environment Claude's sessions run in: the identifier of an active environment of the organization, starting with `env_`, or of a self-hosted runner pool of the organization that every member may use, starting with `ccpool_`. Null clears it.

    minLength: 1, maxLength: 64

  - `guest_policy: optional BetaClaudeTagGuestPolicy or null`

    What Claude does in a channel while a Slack guest is in it. Null clears it.

    - `BetaClaudeTagGuestPolicyAllow object`

      Claude answers in the channel.

      - `type: "allow"`

    - `BetaClaudeTagGuestPolicyRestrict object`

      Claude does not answer in the channel.

      - `type: "restrict"`

    - `BetaClaudeTagGuestPolicyChannelOnly object`

      Claude answers with only the Bundles attached to the channel itself.

      - `type: "channel_only"`

  - `instructions: optional string or null`

    Instructions for Claude, up to 8,192 characters after leading and trailing white space is trimmed. Null or blank text clears them.

  - `model: optional string or null`

    The model Claude uses: the identifier of a model, or the name of a model line, that the organization is entitled to for Claude Tag. Null clears it.

    minLength: 1, maxLength: 128

  - `reply_mode: optional BetaClaudeTagReplyMode or null`

    How Claude takes part in the channel: `automatic`, `mention_only`, `always_awake` or `thread`. Only a channel takes a reply mode: a workspace update that sends a value is refused, and one that sends null changes nothing. Null never clears it, because a stored reply mode can be changed but never cleared: null changes nothing on a channel that stores none and is refused on a channel that stores one. To get Claude's default behavior, send `automatic`.

    - `BetaClaudeTagReplyModeAutomatic object`

      Claude reads along and joins in when it can help, and pauses on its own in quiet or busy channels.

      - `type: "automatic"`

    - `BetaClaudeTagReplyModeMentionOnly object`

      Claude replies only when it is @-mentioned.

      - `type: "mention_only"`

    - `BetaClaudeTagReplyModeAlwaysAwake object`

      Like `automatic`, but Claude never pauses on its own. Available where it is enabled for the channel.

      - `type: "always_awake"`

    - `BetaClaudeTagReplyModeThread object`

      Every new top-level message in the channel gets its own reply from Claude, in a thread under it. Available where it is enabled for the channel, and only once Claude has been used in the channel.

      - `type: "thread"`
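
Because one refused value stops the whole update, a client may want to check the documented prefixes and lengths before sending. This sketch uses hypothetical function names. It cannot check whether an environment is active or whether the organization is entitled to a model.

```bash
# Hypothetical checks; each returns 0 when the value fits the documented limits.

# Starts with env_ or ccpool_, at most 64 characters.
check_environment_id() {
  case $1 in
    env_*|ccpool_*) [ "${#1}" -le 64 ] ;;
    *) return 1 ;;
  esac
}

# Between 1 and 128 characters.
check_model() {
  [ "${#1}" -ge 1 ] && [ "${#1}" -le 128 ]
}

# At most 8,192 characters once surrounding white space is trimmed.
check_instructions() {
  text=$1
  text=${text#"${text%%[![:space:]]*}"}   # drop leading white space
  text=${text%"${text##*[![:space:]]}"}   # drop trailing white space
  [ "${#text}" -le 8192 ]
}
```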

#### Returns

- `BetaClaudeTagSlackWorkspace object`

  A Slack workspace the organization has connected, either directly or through its Slack Enterprise Grid. It carries the settings the workspace stores or, with `include_inherited`, the settings that apply in it.

  - `type: "slack_workspace"`

  - `id: string`

    The workspace's identifier, starting with `slws_`. It does not change while the workspace stays set up. A workspace that is removed and set up again gets a new identifier, and the old one keeps returning 404; to find the new one, look the workspace up by its Slack identifier.

  - `created_at: string`

    Time the workspace was set up, by whichever route. It stays the same for as long as `id` does.

    format: date-time

  - `settings: BetaClaudeTagSettings`

    What the workspace itself stores or, with `include_inherited`, what applies in it. `sources` names the settings level each value comes from.

    - `enabled: boolean or null`

      Whether Claude is on. The nearest settings level that sets it decides.

    - `environment_id: string or null`

      The identifier of the environment Claude's sessions run in, starting with `env_`, or of a self-hosted runner pool, starting with `ccpool_`. The nearest settings level that sets it decides.

    - `guest_policy: BetaClaudeTagGuestPolicy or null`

      What Claude does in a channel while a Slack guest is in it. The nearest settings level that sets it decides.

      - `BetaClaudeTagGuestPolicyAllow object`

        Claude answers in the channel.

        - `type: "allow"`

      - `BetaClaudeTagGuestPolicyRestrict object`

        Claude does not answer in the channel.

        - `type: "restrict"`

      - `BetaClaudeTagGuestPolicyChannelOnly object`

        Claude answers with only the Bundles attached to the channel itself.

        - `type: "channel_only"`

    - `instructions: string or null`

      Instructions for Claude. Instructions add up: the text from every settings level that sets them is joined, broadest first.

    - `model: string or null`

      The model Claude uses: a model identifier or the name of a model line. The nearest settings level that sets it decides. When none does, Claude uses the product's default model.

    - `reply_mode: BetaClaudeTagReplyMode or null`

      How Claude takes part in the channel. Only a channel stores a reply mode, and no settings level passes one on, so it is always null on a workspace. On a channel, null means the channel stores none yet: Claude then follows the reply mode chosen in Slack if there is one, and `automatic` otherwise. A stored reply mode can be changed but never cleared.

      - `BetaClaudeTagReplyModeAutomatic object`

        Claude reads along and joins in when it can help, and pauses on its own in quiet or busy channels.

        - `type: "automatic"`

      - `BetaClaudeTagReplyModeMentionOnly object`

        Claude replies only when it is @-mentioned.

        - `type: "mention_only"`

      - `BetaClaudeTagReplyModeAlwaysAwake object`

        Like `automatic`, but Claude never pauses on its own. Available where it is enabled for the channel.

        - `type: "always_awake"`

      - `BetaClaudeTagReplyModeThread object`

        Every new top-level message in the channel gets its own reply from Claude, in a thread under it. Available where it is enabled for the channel, and only once Claude has been used in the channel.

        - `type: "thread"`

  - `slack: BetaClaudeTagSlackWorkspaceIdentifiers`

    Slack's own identifier for the workspace.

    - `workspace_id: string`

      Slack's identifier for the workspace, starting with `T`, such as `T0123ABCD`.

  - `sources: BetaClaudeTagSettingSources`

    For each setting, the settings level its value in `settings` comes from.

    - `enabled: BetaClaudeTagSettingSource or null`

      The settings level `enabled` comes from.

      - `BetaClaudeTagSlackChannelSettingSource object`

        The value comes from the addressed Slack channel itself.

        - `type: "slack_channel"`

        - `slack_channel_id: string`

          The channel's identifier, starting with `slch_`.

      - `BetaClaudeTagSlackWorkspaceSettingSource object`

        The value comes from a Slack workspace of the organization.

        - `type: "slack_workspace"`

        - `slack_workspace_id: string`

          The workspace's identifier, starting with `slws_`.

      - `BetaClaudeTagSlackParentChannelSettingSource object`

        The value comes from the channel that a code channel was started from. A parent channel contributes `instructions` and `environment_id` only.

        - `type: "slack_parent_channel"`

        - `slack_channel_id: string`

          The parent channel's identifier, starting with `slch_`.

      - `BetaClaudeTagSlackDefaultSettingSource object`

        The value comes from the organization's Slack defaults, which have no identifier.

        - `type: "slack_default"`

      - `BetaClaudeTagDefaultSettingSource object`

        No settings level sets a value, and the built-in default applies.

        - `type: "default"`

      - `BetaClaudeTagSlackGridChannelSettingSource object`

        The value comes from the addressed channel as it is set up under another workspace of its Enterprise Grid: a channel shared across the Grid keeps one Slack channel identifier in every workspace that sees it.

        - `type: "slack_grid_channel"`

        - `slack: BetaClaudeTagSlackChannelIdentifiers`

          Slack's own identifiers for the channel under that other workspace.

          - `channel_id: string`

            Slack's identifier for the channel, starting with `C` or `G`, such as `C0456EFGH`.

            minLength: 2, maxLength: 32

          - `workspace_id: string`

            Slack's identifier for the workspace the channel is in, starting with `T`, such as `T0123ABCD`.

            minLength: 2, maxLength: 32

    - `environment_id: BetaClaudeTagSettingSource or null`

      The settings level `environment_id` comes from.

    - `guest_policy: BetaClaudeTagSettingSource or null`

      The settings level `guest_policy` comes from.

    - `instructions: array of BetaClaudeTagSettingSource`

      Every settings level that contributes text to `instructions`, broadest first, in the order their text is joined. Empty when none does.

      - `BetaClaudeTagSlackChannelSettingSource object`

        The value comes from the addressed Slack channel itself.

      - `BetaClaudeTagSlackWorkspaceSettingSource object`

        The value comes from a Slack workspace of the organization.

      - `BetaClaudeTagSlackParentChannelSettingSource object`

        The value comes from the channel that a code channel was started from. A parent channel contributes `instructions` and `environment_id` only.

      - `BetaClaudeTagSlackDefaultSettingSource object`

        The value comes from the organization's Slack defaults, which have no identifier.

      - `BetaClaudeTagDefaultSettingSource object`

        No settings level sets a value, and the built-in default applies.

      - `BetaClaudeTagSlackGridChannelSettingSource object`

        The value comes from the addressed channel as it is set up under another workspace of its Enterprise Grid: a channel shared across the Grid keeps one Slack channel identifier in every workspace that sees it.

    - `model: BetaClaudeTagSettingSource or null`

      The settings level `model` comes from.

    - `reply_mode: BetaClaudeTagSettingSource or null`

      The settings level `reply_mode` comes from: the channel, when it stores one. With `include_inherited=true` and no stored mode, it is `default`.

  - `updated_at: string`

    Time Claude Tag's record of the workspace last changed. It moves on every change to a setting and can also move when data that no response exposes changes, so a later value means the workspace should be read again, not necessarily that a setting changed. Attaching or detaching a Bundle does not by itself move it.

    format: date-time
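
Since a later `updated_at` does not prove that a setting changed, a client that caches a workspace can compare the settings themselves. This sketch uses hypothetical function names and sample values. It assumes that both timestamps share the fixed UTC format of the example response, that both `settings` strings are serialized the same way, and that both reads use the stored view.

```bash
# Hypothetical helper: succeed when timestamp $1 is later than timestamp $2.
# Assumption: fixed-width UTC timestamps, so byte order matches time order.
is_later() {
  [ "$1" != "$2" ] &&
    [ "$(printf '%s\n%s\n' "$1" "$2" | LC_ALL=C sort | tail -n 1)" = "$1" ]
}

# Hypothetical helper:
# compare_reads <old updated_at> <old settings> <new updated_at> <new settings>
compare_reads() {
  if ! is_later "$3" "$1"; then
    echo 'not modified'
  elif [ "$2" = "$4" ]; then
    echo 'record moved, settings unchanged'
  else
    echo 'settings changed'
  fi
}

compare_reads '2019-12-27T18:11:19.117Z' '{"enabled":true}' \
              '2019-12-28T09:00:00.000Z' '{"enabled":true}'
# prints: record moved, settings unchanged
```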

#### Errors

Any method can also return the general [HTTP errors](https://platform.claude.com/docs/en/api/errors?sdk=http).

Each code below is the value of `error.details.error_code` in the response body.

- `api_key_scope_missing` (HTTP status 403)

  The API key lacks the scope the request needs: `read:claude_tag` for a read, `write:claude_tag` for a change.

- `claude_tag_writes_not_enabled` (HTTP status 403)

  Changes through the Claude Tag API are not enabled for the organization.

- `compliance_configuration_restricted` (HTTP status 403)

  The organization's compliance configuration does not let Claude Tag store anything new.

- `organization_level_scoped_api_key_required` (HTTP status 403)

  The credential is not a scoped API key that is bound at the organization level.

- `environment_not_found` (HTTP status 404)

  `settings.environment_id` does not name an environment within the organization's reach.

- `slack_channel_set_up_environment_not_found` (HTTP status 404)

  `settings.environment_id` does not name an environment within the organization's reach, and the request had already set the channel up. The channel stays set up with every setting unset.

- `slack_channel_set_up_settings_conflict` (HTTP status 409)

  The request set the channel up, and something else then changed or removed it. None of `settings` was stored.
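
A 404 from this method can point at the environment or at the workspace identifier itself, so the status alone is not enough. A minimal sketch follows; the function name and suggested actions are hypothetical.

```bash
# Hypothetical helper: update_failure_action <HTTP status>, error body on stdin.
update_failure_action() {
  code=$(sed -n 's/.*"error_code": *"\([^"]*\)".*/\1/p' | head -n 1)
  case "$1:$code" in
    404:environment_not_found|404:slack_channel_set_up_environment_not_found)
      echo 'fix settings.environment_id, then resend' ;;
    404:*)
      # A workspace that is removed and set up again has a new id; the old one keeps returning 404.
      echo 'look the workspace up by its Slack identifier' ;;
    409:slack_channel_set_up_settings_conflict)
      echo 'read the current state, then resend' ;;
    403:*)
      echo 'check the API key and organization configuration' ;;
    *)
      echo 'see the general HTTP errors' ;;
  esac
}

echo '{"error": {"details": {"error_code": "environment_not_found"}}}' |
  update_failure_action 404
```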

#### Example

```bash
curl https://api.anthropic.com/v1/organizations/claude_tag/slack_workspaces/$ID \
    -H 'Content-Type: application/json' \
    -H 'anthropic-version: 2026-10-21' \
    -H 'anthropic-beta: experimental-claude-tag-2026-10-21' \
    -H "Authorization: Bearer $ANTHROPIC_API_KEY" \
    -d '{
          "settings": {
            "enabled": true,
            "instructions": "Keep replies short."
          }
        }'
```

##### Response (200)

```json
{
  "id": "id",
  "created_at": "2019-12-27T18:11:19.117Z",
  "settings": {
    "enabled": true,
    "environment_id": "environment_id",
    "guest_policy": {
      "type": "allow"
    },
    "instructions": "instructions",
    "model": "model",
    "reply_mode": {
      "type": "automatic"
    }
  },
  "slack": {
    "workspace_id": "workspace_id"
  },
  "sources": {
    "enabled": {
      "slack_channel_id": "slack_channel_id",
      "type": "slack_channel"
    },
    "environment_id": {
      "slack_channel_id": "slack_channel_id",
      "type": "slack_channel"
    },
    "guest_policy": {
      "slack_channel_id": "slack_channel_id",
      "type": "slack_channel"
    },
    "instructions": [
      {
        "slack_channel_id": "slack_channel_id",
        "type": "slack_channel"
      }
    ],
    "model": {
      "slack_channel_id": "slack_channel_id",
      "type": "slack_channel"
    },
    "reply_mode": {
      "slack_channel_id": "slack_channel_id",
      "type": "slack_channel"
    }
  },
  "type": "slack_workspace",
  "updated_at": "2019-12-27T18:11:19.117Z"
}
```

## Organization › Claude Tag › Bundles

### List Bundles

**GET** `/v1/organizations/claude_tag/bundles`

List the organization's Bundles, newest first by `created_at`. A Bundle that Claude Tag manages for itself is not listed.

#### Query parameters

- `limit: optional number`

  Number of items to return per page, between 1 and 100. Defaults to 20.

  format: int32, maximum: 100

- `page: optional string`

  Opaque cursor from a previous response's `next_page`.

#### Headers

- `"anthropic-version": optional string`

  The version of the Claude API you want to use.

  Read more about versioning and our version history [here](https://platform.claude.com/docs/en/api/versioning?sdk=http).

- `"anthropic-beta": optional array of AnthropicBeta`

  This endpoint is in beta: requests must send `experimental-claude-tag-2026-10-21` in this header.

  - `string`

  - `"computer-use-2024-10-22"`

  - `"computer-use-2025-01-24"`

  - `"output-128k-2025-02-19"`

  - `"mcp-client-2025-04-04"`

  - `"mcp-client-2025-11-20"`

  - `"dev-full-thinking-2025-05-14"`

  - `"interleaved-thinking-2025-05-14"`

  - `"code-execution-2025-05-22"`

  - `"context-1m-2025-08-07"`

  - `"context-management-2025-06-27"`

  - `"model-context-window-exceeded-2025-08-26"`

  - `"fast-mode-2026-02-01"`

  - `"output-300k-2026-03-24"`

  - `"user-profiles-2026-03-24"`

  - `"user-profiles-2026-08-18"`

  - `"user-profiles-2026-09-04"`

  - `"advisor-tool-2026-03-01"`

  - `"managed-agents-2026-04-01"`

  - `"dreaming-2026-04-21"`

  - `"thinking-token-count-2026-05-13"`

  - `"server-side-fallback-2026-06-01"`

  - `"server-side-fallback-2026-07-01"`

  - `"fallback-credit-2026-06-01"`

  - `"fallback-credit-2026-07-01"`

  - `"agent-memory-2026-07-22"`

  - `"mid-conversation-tool-changes-2026-07-01"`

  - `"compact-2026-01-12"`

  - `"computer-use-2025-11-24"`

  - `"mcp-tunnels-2026-06-22"`

  - `"structured-outputs-2025-11-13"`

  - `"task-budgets-2026-03-13"`

  - `"thinking-display-updates-2026-08-18"`

  - `"mid-conversation-output-config-2026-07-01"`

  - `"thinking-binding-controls-2026-08-01"`

  - `"mid-conversation-system-clear-at-2026-08-21"`

  - `"compact-2026-09-04"`

  - `"inline-tools-2026-09-15"`

  - `"mcp-client-2026-09-15"`

  - `"ce-plugins-2026-09-01"`

  - `"spend-limit-reads-2026-09-26"`

  - `"telemetry-destinations-2026-08-11"`

  - `"webhooks-2026-10-07"`

  - `"admin-user-sign-out-2026-10-08"`

  - `"message-threads-2026-08-12"`

  - `"analytics-usage-cost-2026-08-24"`

  - `"experimental-claude-tag-2026-10-21"`

  - `"admin-ip-allowlist-2026-10-22"`

  - `"ce-claude-code-managed-settings-2026-10-06"`

  - `"ce-connectors-2026-09-16"`

  - `"ce-project-tags-2026-10-09"`

  - `"efs-2026-10-01"`

  - `"google-managed-data-controls-2026-09-01"`

  - `"mcp-client-2026-11-21"`

  - `"platform-efs-attestation-2026-11-05"`

  - `"resumption-2026-10-08"`

  - `"thinking-display-titles-2026-12-01"`

  - `"user-profiles-billing-2026-10-01"`

#### Returns

- `data: array of BetaClaudeTagBundle`

  Bundles on this page, newest first.

  - `type: "bundle"`

  - `id: string`

    The Bundle's identifier. Starts with `capp_`.

  - `created_at: string`

    Time the Bundle was created.

    format: date-time

  - `description: string or null`

    What the Bundle is for. Null when it has none.

  - `display_name: string`

    The Bundle's name. Always set.

  - `instructions: string or null`

    Instructions for Claude, added to the instructions of every session that can use the Bundle. Null when it has none.

  - `updated_at: string`

    Time of the last change to the Bundle.

    format: date-time

- `next_page: string or null`

  Cursor for the next page. Null on the last page.

#### Errors

Any method can also return the general [HTTP errors](https://platform.claude.com/docs/en/api/errors?sdk=http).

Each code below is the value of `error.details.error_code` in the response body.

- `api_key_scope_missing` (HTTP status 403)

  The API key lacks the scope the request needs: `read:claude_tag` for a read, `write:claude_tag` for a change.

- `claude_tag_writes_not_enabled` (HTTP status 403)

  Changes through the Claude Tag API are not enabled for the organization.

- `compliance_configuration_restricted` (HTTP status 403)

  The organization's compliance configuration does not let Claude Tag store anything new.

- `organization_level_scoped_api_key_required` (HTTP status 403)

  The credential is not a scoped API key that is bound at the organization level.
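
All four codes share HTTP status 403, so a client has to read `error.details.error_code` to tell them apart. A minimal sketch, assuming `jq` is installed; the function name `explain_claude_tag_error` and the message wording are hypothetical.

```bash
# Hypothetical helper: reads an error response body on stdin and prints a hint.
# Assumption: jq is installed.
explain_claude_tag_error() {
  local code
  # `// empty` prints nothing when the body carries no error_code.
  code=$(jq -r '.error.details.error_code // empty') || return 1
  case "$code" in
    api_key_scope_missing)
      echo "Use a key with read:claude_tag (reads) or write:claude_tag (changes)." ;;
    claude_tag_writes_not_enabled)
      echo "Changes through the Claude Tag API are not enabled." ;;
    compliance_configuration_restricted)
      echo "The compliance configuration blocks storing new data." ;;
    organization_level_scoped_api_key_required)
      echo "Use a scoped API key bound at the organization level." ;;
    "")
      echo "No error_code: treat this as a general HTTP error." ;;
    *)
      echo "Unhandled error_code: $code" ;;
  esac
}
```

Call `curl` without `--fail` when piping into this function, because `--fail` discards the error body.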

#### Example

```bash
curl https://api.anthropic.com/v1/organizations/claude_tag/bundles \
    -H 'anthropic-version: 2026-10-21' \
    -H 'anthropic-beta: experimental-claude-tag-2026-10-21' \
    -H "Authorization: Bearer $ANTHROPIC_API_KEY"
```
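
A single request returns one page. The sketch here follows `next_page` until it is null. It assumes `jq` is installed and sends the cursor back in the `page` query parameter. `list_all_bundles` is a hypothetical name.

```bash
# Hypothetical helper: prints "<id><TAB><display_name>" for every Bundle.
# Assumption: jq is installed.
list_all_bundles() {
  local cursor="" body
  while :; do
    # -G sends the --data-urlencode value in the query string of a GET request.
    # The parameter is omitted on the first request, when cursor is empty.
    body=$(curl -sS --fail -G \
      https://api.anthropic.com/v1/organizations/claude_tag/bundles \
      ${cursor:+--data-urlencode "page=$cursor"} \
      -H 'anthropic-version: 2026-10-21' \
      -H 'anthropic-beta: experimental-claude-tag-2026-10-21' \
      -H "Authorization: Bearer $ANTHROPIC_API_KEY") || return 1
    printf '%s\n' "$body" | jq -r '.data[] | [.id, .display_name] | @tsv'
    # next_page is null on the last page, which leaves cursor empty.
    cursor=$(printf '%s\n' "$body" | jq -r '.next_page // empty')
    [ -n "$cursor" ] || break
  done
}
```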

##### Response (200)

```json
{
  "data": [
    {
      "id": "id",
      "created_at": "2019-12-27T18:11:19.117Z",
      "description": "description",
      "display_name": "display_name",
      "instructions": "instructions",
      "type": "bundle",
      "updated_at": "2019-12-27T18:11:19.117Z"
    }
  ],
  "next_page": "next_page"
}
```

### Create Bundle

**POST** `/v1/organizations/claude_tag/bundles`

Create a Bundle. The new Bundle grants nothing and is not attached to anything. Two Bundles can have the same `display_name`, so repeating the request creates a second Bundle. After a timeout or a 5xx error, wait briefly and list the Bundles to check whether the first request succeeded before you retry. The request returns 400 (`bundle_limit_exceeded`) if the organization already has 400 or more Bundles.

#### Headers

- `"anthropic-version": optional string`

  The version of the Claude API you want to use.

  Read more about versioning and our version history [here](https://platform.claude.com/docs/en/api/versioning?sdk=http).

- `"anthropic-beta": optional array of AnthropicBeta`

  This endpoint is in beta: requests must send `experimental-claude-tag-2026-10-21` in this header.

  - `string`

  - `"computer-use-2024-10-22"`

  - `"computer-use-2025-01-24"`

  - `"output-128k-2025-02-19"`

  - `"mcp-client-2025-04-04"`

  - `"mcp-client-2025-11-20"`

  - `"dev-full-thinking-2025-05-14"`

  - `"interleaved-thinking-2025-05-14"`

  - `"code-execution-2025-05-22"`

  - `"context-1m-2025-08-07"`

  - `"context-management-2025-06-27"`

  - `"model-context-window-exceeded-2025-08-26"`

  - `"fast-mode-2026-02-01"`

  - `"output-300k-2026-03-24"`

  - `"user-profiles-2026-03-24"`

  - `"user-profiles-2026-08-18"`

  - `"user-profiles-2026-09-04"`

  - `"advisor-tool-2026-03-01"`

  - `"managed-agents-2026-04-01"`

  - `"dreaming-2026-04-21"`

  - `"thinking-token-count-2026-05-13"`

  - `"server-side-fallback-2026-06-01"`

  - `"server-side-fallback-2026-07-01"`

  - `"fallback-credit-2026-06-01"`

  - `"fallback-credit-2026-07-01"`

  - `"agent-memory-2026-07-22"`

  - `"mid-conversation-tool-changes-2026-07-01"`

  - `"compact-2026-01-12"`

  - `"computer-use-2025-11-24"`

  - `"mcp-tunnels-2026-06-22"`

  - `"structured-outputs-2025-11-13"`

  - `"task-budgets-2026-03-13"`

  - `"thinking-display-updates-2026-08-18"`

  - `"mid-conversation-output-config-2026-07-01"`

  - `"thinking-binding-controls-2026-08-01"`

  - `"mid-conversation-system-clear-at-2026-08-21"`

  - `"compact-2026-09-04"`

  - `"inline-tools-2026-09-15"`

  - `"mcp-client-2026-09-15"`

  - `"ce-plugins-2026-09-01"`

  - `"spend-limit-reads-2026-09-26"`

  - `"telemetry-destinations-2026-08-11"`

  - `"webhooks-2026-10-07"`

  - `"admin-user-sign-out-2026-10-08"`

  - `"message-threads-2026-08-12"`

  - `"analytics-usage-cost-2026-08-24"`

  - `"experimental-claude-tag-2026-10-21"`

  - `"admin-ip-allowlist-2026-10-22"`

  - `"ce-claude-code-managed-settings-2026-10-06"`

  - `"ce-connectors-2026-09-16"`

  - `"ce-project-tags-2026-10-09"`

  - `"efs-2026-10-01"`

  - `"google-managed-data-controls-2026-09-01"`

  - `"mcp-client-2026-11-21"`

  - `"platform-efs-attestation-2026-11-05"`

  - `"resumption-2026-10-08"`

  - `"thinking-display-titles-2026-12-01"`

  - `"user-profiles-billing-2026-10-01"`

#### Body parameters

- `display_name: string`

  The Bundle's name: a single line of up to 200 bytes (UTF-8) that is not blank. Another Bundle can have the same name.

- `description: optional string or null`

  What the Bundle is for, up to 2,000 bytes (UTF-8). Leading and trailing white space is removed. If null or blank, the Bundle has no description.

- `instructions: optional string or null`

  Instructions for Claude, up to 10,000 bytes (UTF-8), added to the instructions of every session that can use the Bundle. If null or empty, the Bundle has no instructions.
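
These limits count UTF-8 bytes, not characters: `é` takes two bytes, so a name of 101 such characters exceeds 200 bytes. A rough client-side check is sketched here, assuming the arguments are already UTF-8. It measures `description` before trimming, which is the conservative choice; the server's validation remains authoritative. Both function names are hypothetical.

```bash
# Hypothetical helper: byte length of its argument (assumes UTF-8 input).
byte_len() { printf '%s' "$1" | wc -c | tr -d ' '; }

# Hypothetical helper: check_bundle_fields NAME [DESCRIPTION] [INSTRUCTIONS]
check_bundle_fields() {
  local name="$1" description="${2-}" instructions="${3-}"
  # display_name needs at least one non-space character.
  case "$name" in
    *[![:space:]]*) ;;
    *) echo "display_name is blank" >&2; return 1 ;;
  esac
  # wc -l counts newline characters; a single line has none.
  if [ "$(printf '%s' "$name" | wc -l | tr -d ' ')" -gt 0 ]; then
    echo "display_name spans more than one line" >&2; return 1
  fi
  if [ "$(byte_len "$name")" -gt 200 ]; then
    echo "display_name exceeds 200 bytes" >&2; return 1
  fi
  # Assumption: measuring before trimming is at least as strict as the server.
  if [ "$(byte_len "$description")" -gt 2000 ]; then
    echo "description exceeds 2,000 bytes" >&2; return 1
  fi
  if [ "$(byte_len "$instructions")" -gt 10000 ]; then
    echo "instructions exceed 10,000 bytes" >&2; return 1
  fi
}
```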

#### Returns

- `BetaClaudeTagBundle object`

  A named set of access grants that Claude can use in a Slack channel or a Slack workspace: connectors, Plugins, repositories, credentials, and domains. You can create and edit a Bundle in claude.ai or through this API. You can change its connectors or delete it only in claude.ai.

  - `type: "bundle"`

  - `id: string`

    The Bundle's identifier. Starts with `capp_`.

  - `created_at: string`

    Time the Bundle was created.

    format: date-time

  - `description: string or null`

    What the Bundle is for. Null when it has none.

  - `display_name: string`

    The Bundle's name. Always set.

  - `instructions: string or null`

    Instructions for Claude, added to the instructions of every session that can use the Bundle. Null when it has none.

  - `updated_at: string`

    Time of the last change to the Bundle.

    format: date-time

#### Errors

Any method can also return the general [HTTP errors](https://platform.claude.com/docs/en/api/errors?sdk=http).

Each code below is the value of `error.details.error_code` in the response body.

- `bundle_limit_exceeded` (HTTP status 400)

  The organization has reached the limit of 400 Bundles.

- `cmek_not_ruled_out` (HTTP status 400)

  The request is not supported for an organization that may use customer-managed encryption keys.

- `cmek_operation_unsupported` (HTTP status 400)

  The request is not supported for an organization that uses customer-managed encryption keys.

- `api_key_scope_missing` (HTTP status 403)

  The API key lacks the scope the request needs: `read:claude_tag` for a read, `write:claude_tag` for a change.

- `claude_tag_writes_not_enabled` (HTTP status 403)

  Changes through the Claude Tag API are not enabled for the organization.

- `compliance_configuration_restricted` (HTTP status 403)

  The organization's compliance configuration does not let Claude Tag store anything new.

- `organization_level_scoped_api_key_required` (HTTP status 403)

  The credential is not a scoped API key that is bound at the organization level.

- `remote_sessions_not_enabled` (HTTP status 403)

  Remote sessions are not enabled for the organization.

#### Example

```bash
curl https://api.anthropic.com/v1/organizations/claude_tag/bundles \
    -H 'Content-Type: application/json' \
    -H 'anthropic-version: 2026-10-21' \
    -H 'anthropic-beta: experimental-claude-tag-2026-10-21' \
    -H "Authorization: Bearer $ANTHROPIC_API_KEY" \
    -d '{
          "display_name": "display_name"
        }'
```
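
Because a repeated request creates a second Bundle, a retry should first check whether the earlier attempt went through. One possible sketch, assuming `jq` is installed, that no other Bundle already uses the same `display_name`, and that a just-created Bundle appears on the first page of the list (which is sorted newest first). The function names, the 30-second timeout, the 2-second wait, and the three attempts are illustrative choices, not API requirements.

```bash
# Hypothetical helper: calls the Bundles collection with the required headers.
tag_api() {
  curl -sS --max-time 30 \
    -H 'anthropic-version: 2026-10-21' \
    -H 'anthropic-beta: experimental-claude-tag-2026-10-21' \
    -H "Authorization: Bearer $ANTHROPIC_API_KEY" \
    "$@" https://api.anthropic.com/v1/organizations/claude_tag/bundles
}

# Hypothetical helper: creates a Bundle and prints its id.
# Assumptions: jq is installed, and the name is not already in use.
create_bundle() {
  local name="$1" payload response code listing existing attempt
  payload=$(jq -cn --arg name "$name" '{display_name: $name}') || return 1
  for attempt in 1 2 3; do
    # -w appends the HTTP status on its own line after the body.
    if response=$(tag_api -H 'Content-Type: application/json' \
        -w '\n%{http_code}' -d "$payload"); then
      code=$(printf '%s\n' "$response" | tail -n 1)
    else
      code=000  # timeout or other transport failure
    fi
    case "$code" in
      200) printf '%s\n' "$response" | sed '$d' | jq -r .id; return 0 ;;
      000|5??) echo "attempt $attempt failed ($code); checking the list" >&2 ;;
      *) printf '%s\n' "$response" >&2; return 1 ;;
    esac
    sleep 2
    # Stop rather than risk a duplicate if the list cannot be read.
    listing=$(tag_api --fail) || return 1
    existing=$(printf '%s\n' "$listing" | jq -r --arg name "$name" \
      'first(.data[] | select(.display_name == $name) | .id)')
    if [ -n "$existing" ]; then echo "$existing"; return 0; fi
  done
  return 1
}
```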

##### Response (200)

```json
{
  "id": "id",
  "created_at": "2019-12-27T18:11:19.117Z",
  "description": "description",
  "display_name": "display_name",
  "instructions": "instructions",
  "type": "bundle",
  "updated_at": "2019-12-27T18:11:19.117Z"
}
```

### Get Bundle

**GET** `/v1/organizations/claude_tag/bundles/{bundle_id}`

Get one Bundle. The response does not include what the Bundle grants. Use Get Bundle Plugins, Get Bundle Repositories, List Bundle Credentials, and List Bundle Domains to get its Plugins, repositories, credentials (without any secrets), and domains.

#### Path parameters

- `bundle_id: string`

  The Bundle's identifier, starting with `capp_`.

#### Headers

- `"anthropic-version": optional string`

  The version of the Claude API you want to use.

  Read more about versioning and our version history [here](https://platform.claude.com/docs/en/api/versioning?sdk=http).

- `"anthropic-beta": optional array of AnthropicBeta`

  This endpoint is in beta: requests must send `experimental-claude-tag-2026-10-21` in this header.

  - `string`

  - `"computer-use-2024-10-22"`

  - `"computer-use-2025-01-24"`

  - `"output-128k-2025-02-19"`

  - `"mcp-client-2025-04-04"`

  - `"mcp-client-2025-11-20"`

  - `"dev-full-thinking-2025-05-14"`

  - `"interleaved-thinking-2025-05-14"`

  - `"code-execution-2025-05-22"`

  - `"context-1m-2025-08-07"`

  - `"context-management-2025-06-27"`

  - `"model-context-window-exceeded-2025-08-26"`

  - `"fast-mode-2026-02-01"`

  - `"output-300k-2026-03-24"`

  - `"user-profiles-2026-03-24"`

  - `"user-profiles-2026-08-18"`

  - `"user-profiles-2026-09-04"`

  - `"advisor-tool-2026-03-01"`

  - `"managed-agents-2026-04-01"`

  - `"dreaming-2026-04-21"`

  - `"thinking-token-count-2026-05-13"`

  - `"server-side-fallback-2026-06-01"`

  - `"server-side-fallback-2026-07-01"`

  - `"fallback-credit-2026-06-01"`

  - `"fallback-credit-2026-07-01"`

  - `"agent-memory-2026-07-22"`

  - `"mid-conversation-tool-changes-2026-07-01"`

  - `"compact-2026-01-12"`

  - `"computer-use-2025-11-24"`

  - `"mcp-tunnels-2026-06-22"`

  - `"structured-outputs-2025-11-13"`

  - `"task-budgets-2026-03-13"`

  - `"thinking-display-updates-2026-08-18"`

  - `"mid-conversation-output-config-2026-07-01"`

  - `"thinking-binding-controls-2026-08-01"`

  - `"mid-conversation-system-clear-at-2026-08-21"`

  - `"compact-2026-09-04"`

  - `"inline-tools-2026-09-15"`

  - `"mcp-client-2026-09-15"`

  - `"ce-plugins-2026-09-01"`

  - `"spend-limit-reads-2026-09-26"`

  - `"telemetry-destinations-2026-08-11"`

  - `"webhooks-2026-10-07"`

  - `"admin-user-sign-out-2026-10-08"`

  - `"message-threads-2026-08-12"`

  - `"analytics-usage-cost-2026-08-24"`

  - `"experimental-claude-tag-2026-10-21"`

  - `"admin-ip-allowlist-2026-10-22"`

  - `"ce-claude-code-managed-settings-2026-10-06"`

  - `"ce-connectors-2026-09-16"`

  - `"ce-project-tags-2026-10-09"`

  - `"efs-2026-10-01"`

  - `"google-managed-data-controls-2026-09-01"`

  - `"mcp-client-2026-11-21"`

  - `"platform-efs-attestation-2026-11-05"`

  - `"resumption-2026-10-08"`

  - `"thinking-display-titles-2026-12-01"`

  - `"user-profiles-billing-2026-10-01"`

#### Returns

- `BetaClaudeTagBundle object`

  A named set of access grants that Claude can use in a Slack channel or a Slack workspace: connectors, Plugins, repositories, credentials, and domains. You can create and edit a Bundle in claude.ai or through this API. You can change its connectors or delete it only in claude.ai.

  - `type: "bundle"`

  - `id: string`

    The Bundle's identifier. Starts with `capp_`.

  - `created_at: string`

    Time the Bundle was created.

    format: date-time

  - `description: string or null`

    What the Bundle is for. Null when it has none.

  - `display_name: string`

    The Bundle's name. Always set.

  - `instructions: string or null`

    Instructions for Claude, added to the instructions of every session that can use the Bundle. Null when it has none.

  - `updated_at: string`

    Time of the last change to the Bundle.

    format: date-time

#### Errors

Any method can also return the general [HTTP errors](https://platform.claude.com/docs/en/api/errors?sdk=http).

Each code below is the value of `error.details.error_code` in the response body.

- `api_key_scope_missing` (HTTP status 403)

  The API key lacks the scope the request needs: `read:claude_tag` for a read, `write:claude_tag` for a change.

- `claude_tag_writes_not_enabled` (HTTP status 403)

  Changes through the Claude Tag API are not enabled for the organization.

- `compliance_configuration_restricted` (HTTP status 403)

  The organization's compliance configuration does not let Claude Tag store anything new.

- `organization_level_scoped_api_key_required` (HTTP status 403)

  The credential is not a scoped API key that is bound at the organization level.

#### Example

```bash
curl "https://api.anthropic.com/v1/organizations/claude_tag/bundles/$BUNDLE_ID" \
    -H 'anthropic-version: 2026-10-21' \
    -H 'anthropic-beta: experimental-claude-tag-2026-10-21' \
    -H "Authorization: Bearer $ANTHROPIC_API_KEY"
```
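
Since this response leaves out what the Bundle grants, a fuller view takes several requests. A minimal sketch that merges the Bundle with its Plugins and repositories into one JSON object, assuming `jq` is installed; credentials and domains are left out for brevity, and both function names are hypothetical.

```bash
# Hypothetical helper: GET the given URL with the required headers.
tag_get() {
  curl -sS --fail \
    -H 'anthropic-version: 2026-10-21' \
    -H 'anthropic-beta: experimental-claude-tag-2026-10-21' \
    -H "Authorization: Bearer $ANTHROPIC_API_KEY" \
    "$1"
}

# Hypothetical helper: describe_bundle BUNDLE_ID (assumes jq is installed).
describe_bundle() {
  local base="https://api.anthropic.com/v1/organizations/claude_tag/bundles/$1"
  local bundle plugins repos
  bundle=$(tag_get "$base") || return 1
  plugins=$(tag_get "$base/plugins") || return 1
  repos=$(tag_get "$base/repositories") || return 1
  # -s collects the three responses into one array, in the order printed.
  printf '%s\n' "$bundle" "$plugins" "$repos" | jq -s '
    .[0] + {
      plugin_ids: .[1].plugin_ids,
      repositories: .[2].repositories,
      read_only_repositories: .[2].read_only_repositories
    }'
}
```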

##### Response (200)

```json
{
  "id": "id",
  "created_at": "2019-12-27T18:11:19.117Z",
  "description": "description",
  "display_name": "display_name",
  "instructions": "instructions",
  "type": "bundle",
  "updated_at": "2019-12-27T18:11:19.117Z"
}
```

### Update Bundle

**POST** `/v1/organizations/claude_tag/bundles/{bundle_id}`

Change a Bundle's name, description, or instructions. The update is partial: a field you omit is unchanged. To clear `description` or `instructions`, send null or an empty string. If two updates conflict, the later one wins. Sessions that start after the change use the new instructions; sessions already running keep the ones they started with. Some Bundles are managed in claude.ai; updating one of those returns 400.

#### Path parameters

- `bundle_id: string`

  The Bundle's identifier, starting with `capp_`.

#### Headers

- `"anthropic-version": optional string`

  The version of the Claude API you want to use.

  Read more about versioning and our version history [here](https://platform.claude.com/docs/en/api/versioning?sdk=http).

- `"anthropic-beta": optional array of AnthropicBeta`

  This endpoint is in beta: requests must send `experimental-claude-tag-2026-10-21` in this header.

  - `string`

  - `"computer-use-2024-10-22"`

  - `"computer-use-2025-01-24"`

  - `"output-128k-2025-02-19"`

  - `"mcp-client-2025-04-04"`

  - `"mcp-client-2025-11-20"`

  - `"dev-full-thinking-2025-05-14"`

  - `"interleaved-thinking-2025-05-14"`

  - `"code-execution-2025-05-22"`

  - `"context-1m-2025-08-07"`

  - `"context-management-2025-06-27"`

  - `"model-context-window-exceeded-2025-08-26"`

  - `"fast-mode-2026-02-01"`

  - `"output-300k-2026-03-24"`

  - `"user-profiles-2026-03-24"`

  - `"user-profiles-2026-08-18"`

  - `"user-profiles-2026-09-04"`

  - `"advisor-tool-2026-03-01"`

  - `"managed-agents-2026-04-01"`

  - `"dreaming-2026-04-21"`

  - `"thinking-token-count-2026-05-13"`

  - `"server-side-fallback-2026-06-01"`

  - `"server-side-fallback-2026-07-01"`

  - `"fallback-credit-2026-06-01"`

  - `"fallback-credit-2026-07-01"`

  - `"agent-memory-2026-07-22"`

  - `"mid-conversation-tool-changes-2026-07-01"`

  - `"compact-2026-01-12"`

  - `"computer-use-2025-11-24"`

  - `"mcp-tunnels-2026-06-22"`

  - `"structured-outputs-2025-11-13"`

  - `"task-budgets-2026-03-13"`

  - `"thinking-display-updates-2026-08-18"`

  - `"mid-conversation-output-config-2026-07-01"`

  - `"thinking-binding-controls-2026-08-01"`

  - `"mid-conversation-system-clear-at-2026-08-21"`

  - `"compact-2026-09-04"`

  - `"inline-tools-2026-09-15"`

  - `"mcp-client-2026-09-15"`

  - `"ce-plugins-2026-09-01"`

  - `"spend-limit-reads-2026-09-26"`

  - `"telemetry-destinations-2026-08-11"`

  - `"webhooks-2026-10-07"`

  - `"admin-user-sign-out-2026-10-08"`

  - `"message-threads-2026-08-12"`

  - `"analytics-usage-cost-2026-08-24"`

  - `"experimental-claude-tag-2026-10-21"`

  - `"admin-ip-allowlist-2026-10-22"`

  - `"ce-claude-code-managed-settings-2026-10-06"`

  - `"ce-connectors-2026-09-16"`

  - `"ce-project-tags-2026-10-09"`

  - `"efs-2026-10-01"`

  - `"google-managed-data-controls-2026-09-01"`

  - `"mcp-client-2026-11-21"`

  - `"platform-efs-attestation-2026-11-05"`

  - `"resumption-2026-10-08"`

  - `"thinking-display-titles-2026-12-01"`

  - `"user-profiles-billing-2026-10-01"`

#### Body parameters

- `description: optional string or null`

  What the Bundle is for, up to 2,000 bytes (UTF-8). Leading and trailing white space is removed. Null or blank clears it.

- `display_name: optional string`

  The Bundle's name: a single line of up to 200 bytes (UTF-8) that is not blank. Another Bundle can have the same name.

- `instructions: optional string or null`

  Instructions for Claude, up to 10,000 bytes (UTF-8), added to the instructions of every session that can use the Bundle. Null or an empty string clears them.

#### Returns

- `BetaClaudeTagBundle object`

  A named set of access grants that Claude can use in a Slack channel or a Slack workspace: connectors, Plugins, repositories, credentials, and domains. You can create and edit a Bundle in claude.ai or through this API. You can change its connectors or delete it only in claude.ai.

  - `type: "bundle"`

  - `id: string`

    The Bundle's identifier. Starts with `capp_`.

  - `created_at: string`

    Time the Bundle was created.

    format: date-time

  - `description: string or null`

    What the Bundle is for. Null when it has none.

  - `display_name: string`

    The Bundle's name. Always set.

  - `instructions: string or null`

    Instructions for Claude, added to the instructions of every session that can use the Bundle. Null when it has none.

  - `updated_at: string`

    Time of the last change to the Bundle.

    format: date-time

#### Errors

Any method can also return the general [HTTP errors](https://platform.claude.com/docs/en/api/errors?sdk=http).

Each code below is the value of `error.details.error_code` in the response body.

- `bundle_attachment_not_supported` (HTTP status 400)

  The Bundle has an attachment that this API cannot edit, so the Bundle can be changed only in claude.ai.

- `bundle_on_call` (HTTP status 400)

  The Bundle is managed in claude.ai and cannot be changed through the API.

- `cmek_not_ruled_out` (HTTP status 400)

  The request is not supported for an organization that may use customer-managed encryption keys.

- `cmek_operation_unsupported` (HTTP status 400)

  The request is not supported for an organization that uses customer-managed encryption keys.

- `api_key_scope_missing` (HTTP status 403)

  The API key lacks the scope the request needs: `read:claude_tag` for a read, `write:claude_tag` for a change.

- `claude_tag_writes_not_enabled` (HTTP status 403)

  Changes through the Claude Tag API are not enabled for the organization.

- `compliance_configuration_restricted` (HTTP status 403)

  The organization's compliance configuration does not let Claude Tag store anything new.

- `organization_level_scoped_api_key_required` (HTTP status 403)

  The credential is not a scoped API key that is bound at the organization level.

- `remote_sessions_not_enabled` (HTTP status 403)

  Remote sessions are not enabled for the organization.

- `slack_channel_set_up_settings_conflict` (HTTP status 409)

  The request set up the channel, and then something else changed or removed it. None of `settings` was stored.

#### Example

```bash
curl "https://api.anthropic.com/v1/organizations/claude_tag/bundles/$BUNDLE_ID" \
    -H 'Content-Type: application/json' \
    -H 'anthropic-version: 2026-10-21' \
    -H 'anthropic-beta: experimental-claude-tag-2026-10-21' \
    -H "Authorization: Bearer $ANTHROPIC_API_KEY" \
    -d '{}'
```
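
An empty body leaves every field unchanged. To show the three cases of a partial update (set, clear, and leave alone), this sketch renames a Bundle, clears its description with null, and omits `instructions`. It assumes `jq` is installed; the function name is hypothetical.

```bash
# Hypothetical helper: rename_and_clear_description BUNDLE_ID NEW_NAME
# Assumption: jq is installed.
rename_and_clear_description() {
  local payload
  # display_name is set, description is cleared, and instructions is omitted,
  # so the instructions stay as they are. --arg handles JSON escaping.
  payload=$(jq -cn --arg name "$2" '{display_name: $name, description: null}') || return 1
  curl -sS --fail "https://api.anthropic.com/v1/organizations/claude_tag/bundles/$1" \
    -H 'Content-Type: application/json' \
    -H 'anthropic-version: 2026-10-21' \
    -H 'anthropic-beta: experimental-claude-tag-2026-10-21' \
    -H "Authorization: Bearer $ANTHROPIC_API_KEY" \
    -d "$payload"
}
```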

##### Response (200)

```json
{
  "id": "id",
  "created_at": "2019-12-27T18:11:19.117Z",
  "description": "description",
  "display_name": "display_name",
  "instructions": "instructions",
  "type": "bundle",
  "updated_at": "2019-12-27T18:11:19.117Z"
}
```

## Organization › Claude Tag › Bundles › Plugins

### Get Bundle Plugins

**GET** `/v1/organizations/claude_tag/bundles/{bundle_id}/plugins`

Get the identifiers of the Plugins a Bundle holds.

#### Path parameters

- `bundle_id: string`

  The Bundle's identifier, starting with `capp_`.

#### Headers

- `"anthropic-version": optional string`

  The version of the Claude API you want to use.

  Read more about versioning and our version history [here](https://platform.claude.com/docs/en/api/versioning?sdk=http).

- `"anthropic-beta": optional array of AnthropicBeta`

  This endpoint is in beta: requests must send `experimental-claude-tag-2026-10-21` in this header.

  - `string`

  - `"computer-use-2024-10-22"`

  - `"computer-use-2025-01-24"`

  - `"output-128k-2025-02-19"`

  - `"mcp-client-2025-04-04"`

  - `"mcp-client-2025-11-20"`

  - `"dev-full-thinking-2025-05-14"`

  - `"interleaved-thinking-2025-05-14"`

  - `"code-execution-2025-05-22"`

  - `"context-1m-2025-08-07"`

  - `"context-management-2025-06-27"`

  - `"model-context-window-exceeded-2025-08-26"`

  - `"fast-mode-2026-02-01"`

  - `"output-300k-2026-03-24"`

  - `"user-profiles-2026-03-24"`

  - `"user-profiles-2026-08-18"`

  - `"user-profiles-2026-09-04"`

  - `"advisor-tool-2026-03-01"`

  - `"managed-agents-2026-04-01"`

  - `"dreaming-2026-04-21"`

  - `"thinking-token-count-2026-05-13"`

  - `"server-side-fallback-2026-06-01"`

  - `"server-side-fallback-2026-07-01"`

  - `"fallback-credit-2026-06-01"`

  - `"fallback-credit-2026-07-01"`

  - `"agent-memory-2026-07-22"`

  - `"mid-conversation-tool-changes-2026-07-01"`

  - `"compact-2026-01-12"`

  - `"computer-use-2025-11-24"`

  - `"mcp-tunnels-2026-06-22"`

  - `"structured-outputs-2025-11-13"`

  - `"task-budgets-2026-03-13"`

  - `"thinking-display-updates-2026-08-18"`

  - `"mid-conversation-output-config-2026-07-01"`

  - `"thinking-binding-controls-2026-08-01"`

  - `"mid-conversation-system-clear-at-2026-08-21"`

  - `"compact-2026-09-04"`

  - `"inline-tools-2026-09-15"`

  - `"mcp-client-2026-09-15"`

  - `"ce-plugins-2026-09-01"`

  - `"spend-limit-reads-2026-09-26"`

  - `"telemetry-destinations-2026-08-11"`

  - `"webhooks-2026-10-07"`

  - `"admin-user-sign-out-2026-10-08"`

  - `"message-threads-2026-08-12"`

  - `"analytics-usage-cost-2026-08-24"`

  - `"experimental-claude-tag-2026-10-21"`

  - `"admin-ip-allowlist-2026-10-22"`

  - `"ce-claude-code-managed-settings-2026-10-06"`

  - `"ce-connectors-2026-09-16"`

  - `"ce-project-tags-2026-10-09"`

  - `"efs-2026-10-01"`

  - `"google-managed-data-controls-2026-09-01"`

  - `"mcp-client-2026-11-21"`

  - `"platform-efs-attestation-2026-11-05"`

  - `"resumption-2026-10-08"`

  - `"thinking-display-titles-2026-12-01"`

  - `"user-profiles-billing-2026-10-01"`

#### Returns

- `BetaClaudeTagBundlePlugins object`

  The Plugins a Bundle holds, which load in the sessions that can use the Bundle.

  - `type: "bundle_plugins"`

  - `bundle_id: string`

    The Bundle's identifier. Starts with `capp_`.

  - `plugin_ids: array of string`

    The Plugins' identifiers, in the order the Bundle holds them. Each starts with `plugin_`, except that an entry added in claude.ai can have another form. Empty when the Bundle holds no Plugins.

#### Errors

Any method can also return the general [HTTP errors](https://platform.claude.com/docs/en/api/errors?sdk=http).

Each code below is the value of `error.details.error_code` in the response body.

- `api_key_scope_missing` (HTTP status 403)

  The API key lacks the scope the request needs: `read:claude_tag` for a read, `write:claude_tag` for a change.

- `claude_tag_writes_not_enabled` (HTTP status 403)

  Changes through the Claude Tag API are not enabled for the organization.

- `compliance_configuration_restricted` (HTTP status 403)

  The organization's compliance configuration does not let Claude Tag store anything new.

- `organization_level_scoped_api_key_required` (HTTP status 403)

  The credential is not a scoped API key that is bound at the organization level.

#### Example

```bash
curl "https://api.anthropic.com/v1/organizations/claude_tag/bundles/$BUNDLE_ID/plugins" \
    -H 'anthropic-version: 2026-10-21' \
    -H 'anthropic-beta: experimental-claude-tag-2026-10-21' \
    -H "Authorization: Bearer $ANTHROPIC_API_KEY"
```

##### Response (200)

```json
{
  "bundle_id": "capp_011CZkZjLP1cWxj5EtMmdgbq",
  "plugin_ids": [
    "plugin_01JyHfbRkZvD1gW7oTqXc3Ne"
  ],
  "type": "bundle_plugins"
}
```

### Update Bundle Plugins

**POST** `/v1/organizations/claude_tag/bundles/{bundle_id}/plugins`

Replace the Plugins a Bundle holds. `plugin_ids` replaces the whole list: null or an empty list clears it, and omitting the field changes nothing. Each Plugin the update adds must be available to the organization; a Plugin the Bundle already holds can always be kept. If two updates conflict, the later one wins. Some Bundles are managed in claude.ai; updating one of those returns 400.

#### Path parameters

- `bundle_id: string`

  The Bundle's identifier, starting with `capp_`.

#### Headers

- `"anthropic-version": optional string`

  The version of the Claude API you want to use.

  Read more about versioning and our version history [here](https://platform.claude.com/docs/en/api/versioning?sdk=http).

- `"anthropic-beta": optional array of AnthropicBeta`

  This endpoint is in beta: requests must send `experimental-claude-tag-2026-10-21` in this header.

  - `string`

  - `"computer-use-2024-10-22"`

  - `"computer-use-2025-01-24"`

  - `"output-128k-2025-02-19"`

  - `"mcp-client-2025-04-04"`

  - `"mcp-client-2025-11-20"`

  - `"dev-full-thinking-2025-05-14"`

  - `"interleaved-thinking-2025-05-14"`

  - `"code-execution-2025-05-22"`

  - `"context-1m-2025-08-07"`

  - `"context-management-2025-06-27"`

  - `"model-context-window-exceeded-2025-08-26"`

  - `"fast-mode-2026-02-01"`

  - `"output-300k-2026-03-24"`

  - `"user-profiles-2026-03-24"`

  - `"user-profiles-2026-08-18"`

  - `"user-profiles-2026-09-04"`

  - `"advisor-tool-2026-03-01"`

  - `"managed-agents-2026-04-01"`

  - `"dreaming-2026-04-21"`

  - `"thinking-token-count-2026-05-13"`

  - `"server-side-fallback-2026-06-01"`

  - `"server-side-fallback-2026-07-01"`

  - `"fallback-credit-2026-06-01"`

  - `"fallback-credit-2026-07-01"`

  - `"agent-memory-2026-07-22"`

  - `"mid-conversation-tool-changes-2026-07-01"`

  - `"compact-2026-01-12"`

  - `"computer-use-2025-11-24"`

  - `"mcp-tunnels-2026-06-22"`

  - `"structured-outputs-2025-11-13"`

  - `"task-budgets-2026-03-13"`

  - `"thinking-display-updates-2026-08-18"`

  - `"mid-conversation-output-config-2026-07-01"`

  - `"thinking-binding-controls-2026-08-01"`

  - `"mid-conversation-system-clear-at-2026-08-21"`

  - `"compact-2026-09-04"`

  - `"inline-tools-2026-09-15"`

  - `"mcp-client-2026-09-15"`

  - `"ce-plugins-2026-09-01"`

  - `"spend-limit-reads-2026-09-26"`

  - `"telemetry-destinations-2026-08-11"`

  - `"webhooks-2026-10-07"`

  - `"admin-user-sign-out-2026-10-08"`

  - `"message-threads-2026-08-12"`

  - `"analytics-usage-cost-2026-08-24"`

  - `"experimental-claude-tag-2026-10-21"`

  - `"admin-ip-allowlist-2026-10-22"`

  - `"ce-claude-code-managed-settings-2026-10-06"`

  - `"ce-connectors-2026-09-16"`

  - `"ce-project-tags-2026-10-09"`

  - `"efs-2026-10-01"`

  - `"google-managed-data-controls-2026-09-01"`

  - `"mcp-client-2026-11-21"`

  - `"platform-efs-attestation-2026-11-05"`

  - `"resumption-2026-10-08"`

  - `"thinking-display-titles-2026-12-01"`

  - `"user-profiles-billing-2026-10-01"`

#### Body parameters

- `plugin_ids: optional array of string or null`

  The full list of Plugins the Bundle should hold; it replaces the current list. Each entry the update adds must be an identifier starting with `plugin_`; entries the Bundle already holds can be sent back as they are. When the update adds an entry, the list can hold at most 200 distinct entries. Null or an empty list clears it.

#### Returns

- `BetaClaudeTagBundlePlugins object`

  The Plugins a Bundle holds, which load in the sessions that can use the Bundle.

  - `type: "bundle_plugins"`

  - `bundle_id: string`

    The Bundle's identifier. Starts with `capp_`.

  - `plugin_ids: array of string`

    The Plugins' identifiers, in the order the Bundle holds them. Each starts with `plugin_`, except that an entry added in claude.ai can have another form. Empty when the Bundle holds no Plugins.

#### Errors

Any method can also return the general [HTTP errors](https://platform.claude.com/docs/en/api/errors?sdk=http).

Each code below is the value of `error.details.error_code` in the response body.

- `bundle_attachment_not_supported` (HTTP status 400)

  The Bundle has an attachment that this API cannot edit, so the Bundle can be changed only in claude.ai.

- `bundle_on_call` (HTTP status 400)

  The Bundle is managed in claude.ai and cannot be changed through the API.

- `cmek_not_ruled_out` (HTTP status 400)

  The request is not supported for an organization that may use customer-managed encryption keys.

- `cmek_operation_unsupported` (HTTP status 400)

  The request is not supported for an organization that uses customer-managed encryption keys.

- `plugin_limit_exceeded` (HTTP status 400)

  The update adds an entry, and the list would hold more than 200 distinct entries.

- `plugin_not_available` (HTTP status 400)

  The update adds a Plugin that is not available to the organization.

- `api_key_scope_missing` (HTTP status 403)

  The API key lacks the scope the request needs: `read:claude_tag` for a read, `write:claude_tag` for a change.

- `claude_tag_writes_not_enabled` (HTTP status 403)

  Changes through the Claude Tag API are not enabled for the organization.

- `compliance_configuration_restricted` (HTTP status 403)

  The organization's compliance configuration does not let Claude Tag store anything new.

- `organization_level_scoped_api_key_required` (HTTP status 403)

  The credential is not a scoped API key that is bound at the organization level.

- `remote_sessions_not_enabled` (HTTP status 403)

  Remote sessions are not enabled for the organization.

- `slack_channel_set_up_settings_conflict` (HTTP status 409)

  The request set up the channel, and then something else changed or removed it. None of `settings` was stored.

#### Example

```bash
curl "https://api.anthropic.com/v1/organizations/claude_tag/bundles/$BUNDLE_ID/plugins" \
    -H 'Content-Type: application/json' \
    -H 'anthropic-version: 2026-10-21' \
    -H 'anthropic-beta: experimental-claude-tag-2026-10-21' \
    -H "Authorization: Bearer $ANTHROPIC_API_KEY" \
    -d '{
          "plugin_ids": [
            "plugin_01JyHfbRkZvD1gW7oTqXc3Ne"
          ]
        }'
```
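
Because `plugin_ids` replaces the whole list, adding one Plugin means reading the current list and sending it back with the new entry appended. A minimal read-modify-write sketch, assuming `jq` is installed; the function name is hypothetical.

```bash
# Hypothetical helper: add_plugin_to_bundle BUNDLE_ID PLUGIN_ID
# Assumption: jq is installed.
add_plugin_to_bundle() {
  local url="https://api.anthropic.com/v1/organizations/claude_tag/bundles/$1/plugins"
  local current payload
  current=$(curl -sS --fail "$url" \
    -H 'anthropic-version: 2026-10-21' \
    -H 'anthropic-beta: experimental-claude-tag-2026-10-21' \
    -H "Authorization: Bearer $ANTHROPIC_API_KEY") || return 1
  # Keep existing entries as they are; append the new id only if it is absent.
  payload=$(printf '%s\n' "$current" | jq -c --arg id "$2" \
    '{plugin_ids: (.plugin_ids | if any(.[]; . == $id) then . else . + [$id] end)}') || return 1
  curl -sS --fail "$url" \
    -H 'Content-Type: application/json' \
    -H 'anthropic-version: 2026-10-21' \
    -H 'anthropic-beta: experimental-claude-tag-2026-10-21' \
    -H "Authorization: Bearer $ANTHROPIC_API_KEY" \
    -d "$payload"
}
```

The later update wins, so a change made by someone else between the read and the write is overwritten.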

##### Response (200)

```json
{
  "bundle_id": "capp_011CZkZjLP1cWxj5EtMmdgbq",
  "plugin_ids": [
    "plugin_01JyHfbRkZvD1gW7oTqXc3Ne"
  ],
  "type": "bundle_plugins"
}
```

## Organization › Claude Tag › Bundles › Repositories

### Get Bundle Repositories

**GET** `/v1/organizations/claude_tag/bundles/{bundle_id}/repositories`

Get the current names of the GitHub repositories to which a Bundle grants Claude write or read-only access. The response omits access to a personal account's repositories and access that Claude's GitHub App cannot currently use.
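
The response splits repositories by access level. This sketch prints each repository next to its level, assuming `jq` is installed and that `repositories` (write access) is an array of strings like `read_only_repositories`; the function name is hypothetical.

```bash
# Hypothetical helper: prints "<repository><TAB><access>" for a Bundle.
# Assumptions: jq is installed, and `repositories` is an array of strings.
list_repository_access() {
  local body
  body=$(curl -sS --fail \
    "https://api.anthropic.com/v1/organizations/claude_tag/bundles/$1/repositories" \
    -H 'anthropic-version: 2026-10-21' \
    -H 'anthropic-beta: experimental-claude-tag-2026-10-21' \
    -H "Authorization: Bearer $ANTHROPIC_API_KEY") || return 1
  # A repository with write access appears only in `repositories`.
  printf '%s\n' "$body" | jq -r '
    (.repositories[] | [., "write"]),
    (.read_only_repositories[] | [., "read-only"])
    | @tsv'
}
```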

#### Path parameters

- `bundle_id: string`

  The Bundle's identifier, starting with `capp_`.

#### Headers

- `"anthropic-version": optional string`

  The version of the Claude API you want to use.

  Read more about versioning and our version history [here](https://platform.claude.com/docs/en/api/versioning?sdk=http).

- `"anthropic-beta": optional array of AnthropicBeta`

  This endpoint is in beta: requests must send `experimental-claude-tag-2026-10-21` in this header.

  - `string`

  - `"computer-use-2024-10-22"`

  - `"computer-use-2025-01-24"`

  - `"output-128k-2025-02-19"`

  - `"mcp-client-2025-04-04"`

  - `"mcp-client-2025-11-20"`

  - `"dev-full-thinking-2025-05-14"`

  - `"interleaved-thinking-2025-05-14"`

  - `"code-execution-2025-05-22"`

  - `"context-1m-2025-08-07"`

  - `"context-management-2025-06-27"`

  - `"model-context-window-exceeded-2025-08-26"`

  - `"fast-mode-2026-02-01"`

  - `"output-300k-2026-03-24"`

  - `"user-profiles-2026-03-24"`

  - `"user-profiles-2026-08-18"`

  - `"user-profiles-2026-09-04"`

  - `"advisor-tool-2026-03-01"`

  - `"managed-agents-2026-04-01"`

  - `"dreaming-2026-04-21"`

  - `"thinking-token-count-2026-05-13"`

  - `"server-side-fallback-2026-06-01"`

  - `"server-side-fallback-2026-07-01"`

  - `"fallback-credit-2026-06-01"`

  - `"fallback-credit-2026-07-01"`

  - `"agent-memory-2026-07-22"`

  - `"mid-conversation-tool-changes-2026-07-01"`

  - `"compact-2026-01-12"`

  - `"computer-use-2025-11-24"`

  - `"mcp-tunnels-2026-06-22"`

  - `"structured-outputs-2025-11-13"`

  - `"task-budgets-2026-03-13"`

  - `"thinking-display-updates-2026-08-18"`

  - `"mid-conversation-output-config-2026-07-01"`

  - `"thinking-binding-controls-2026-08-01"`

  - `"mid-conversation-system-clear-at-2026-08-21"`

  - `"compact-2026-09-04"`

  - `"inline-tools-2026-09-15"`

  - `"mcp-client-2026-09-15"`

  - `"ce-plugins-2026-09-01"`

  - `"spend-limit-reads-2026-09-26"`

  - `"telemetry-destinations-2026-08-11"`

  - `"webhooks-2026-10-07"`

  - `"admin-user-sign-out-2026-10-08"`

  - `"message-threads-2026-08-12"`

  - `"analytics-usage-cost-2026-08-24"`

  - `"experimental-claude-tag-2026-10-21"`

  - `"admin-ip-allowlist-2026-10-22"`

  - `"ce-claude-code-managed-settings-2026-10-06"`

  - `"ce-connectors-2026-09-16"`

  - `"ce-project-tags-2026-10-09"`

  - `"efs-2026-10-01"`

  - `"google-managed-data-controls-2026-09-01"`

  - `"mcp-client-2026-11-21"`

  - `"platform-efs-attestation-2026-11-05"`

  - `"resumption-2026-10-08"`

  - `"thinking-display-titles-2026-12-01"`

  - `"user-profiles-billing-2026-10-01"`

#### Returns

- `BetaClaudeTagBundleRepositories object`

  The GitHub repositories a Bundle grants Claude write access or read-only access to.

  - `type: "bundle_repositories"`

  - `bundle_id: string`

    The Bundle's identifier, starting with `capp_`.

  - `read_only_repositories: array of string`

    The repositories with read-only access, spelled and sorted like `repositories`. A repository with write access appears only in `repositories`.

  - `repositories: array of string`

    The repositories with write access. Each entry has the form `owner/repo`, or `owner/*` for every repository Claude's GitHub App reaches in that GitHub organization, and is prefixed with `host/` on a GitHub Enterprise host. Entries use GitHub's current spelling, and the list is sorted by code point after lowercasing.
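
To compare a local list with a response, it helps to sort it the same way. A minimal sketch, assuming ASCII entries; `sort_repositories` is a hypothetical helper and `Acme/Web` is a made-up entry.

```bash
# Hypothetical helper: sort entries (one per line on stdin) by code point
# after lowercasing, keeping each entry's original spelling.
sort_repositories() {
  # Prefix each entry with a lowercased key, sort bytewise, then drop the key.
  awk '{ print tolower($0) "\t" $0 }' | LC_ALL=C sort | cut -f 2
}

printf '%s\n' 'acme/api' 'Acme/Web' 'acme-labs/*' | sort_repositories
# acme-labs/*
# acme/api
# Acme/Web
```

`acme-labs/*` sorts first because `-` (U+002D) comes before `/` (U+002F). `LC_ALL=C` keeps `sort` from applying locale collation rules.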

#### Errors

Any method can also return the general [HTTP errors](https://platform.claude.com/docs/en/api/errors?sdk=http).

Each code below is the value of `error.details.error_code` in the response body.

- `api_key_scope_missing` (HTTP status 403)

  The API key lacks the scope the request needs: `read:claude_tag` for a read, `write:claude_tag` for a change.

- `claude_tag_writes_not_enabled` (HTTP status 403)

  Changes through the Claude Tag API are not enabled for the organization.

- `compliance_configuration_restricted` (HTTP status 403)

  The organization's compliance configuration does not let Claude Tag store anything new.

- `organization_level_scoped_api_key_required` (HTTP status 403)

  The credential is not a scoped API key that is bound at the organization level.
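
All four codes share HTTP status 403, so a client has to read `error_code` to tell them apart. A minimal sketch: `error_code` and `explain_403` are hypothetical helpers, the messages are illustrative, and the sample body is trimmed to the one field it needs.

```bash
# Hypothetical helper: print the error_code value from a JSON body on stdin.
# Assumes the key and its value are on the same line.
error_code() {
  sed -n 's/.*"error_code" *: *"\([^"]*\)".*/\1/p'
}

# Hypothetical helper: map a 403 error code to an illustrative message.
explain_403() {
  case "$1" in
    api_key_scope_missing) echo 'key needs read:claude_tag or write:claude_tag' ;;
    claude_tag_writes_not_enabled) echo 'API changes are not enabled' ;;
    compliance_configuration_restricted) echo 'blocked by compliance configuration' ;;
    organization_level_scoped_api_key_required) echo 'use an organization-level scoped key' ;;
    *) echo "unrecognized error code: $1" ;;
  esac
}

# Trimmed sample body (assumption: real responses carry more fields).
body='{"error": {"details": {"error_code": "api_key_scope_missing"}}}'
explain_403 "$(printf '%s\n' "$body" | error_code)"
# key needs read:claude_tag or write:claude_tag
```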

#### Example

```bash
curl https://api.anthropic.com/v1/organizations/claude_tag/bundles/$BUNDLE_ID/repositories \
    -H 'anthropic-version: 2026-10-21' \
    -H 'anthropic-beta: experimental-claude-tag-2026-10-21' \
    -H "Authorization: Bearer $ANTHROPIC_API_KEY"
```

##### Response (200)

```json
{
  "bundle_id": "capp_011CZkZjLP1cWxj5EtMmdgbq",
  "read_only_repositories": [
    "acme/docs"
  ],
  "repositories": [
    "acme/api",
    "acme-labs/*"
  ],
  "type": "bundle_repositories"
}
```

### Update Bundle Repositories

**POST** `/v1/organizations/claude_tag/bundles/{bundle_id}/repositories`

Replace the GitHub repositories a Bundle grants Claude write access or read-only access to. An omitted list is left unchanged, and null or an empty list clears it. To move a repository from one list to the other, send both lists. Each entry that a list does not already hold must be available to the organization.

Access that a read does not return is left as it is, with one exception: adding `owner/*` removes access to any repository in that GitHub organization that Claude's GitHub App no longer reaches. The later of two updates wins. Some Bundles are managed in claude.ai, and updating one returns 400.
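
Moving a repository takes both lists in a single request. A minimal sketch, assuming the Bundle currently grants read-only access to `acme/docs` and write access to `acme-labs/*` and `acme/api`; `set_bundle_repositories` is a hypothetical helper.

```bash
# Hypothetical helper: replace both lists in one request.
# $1: JSON array for read_only_repositories, $2: JSON array for repositories.
set_bundle_repositories() {
  curl -sS "https://api.anthropic.com/v1/organizations/claude_tag/bundles/$BUNDLE_ID/repositories" \
      -H 'Content-Type: application/json' \
      -H 'anthropic-version: 2026-10-21' \
      -H 'anthropic-beta: experimental-claude-tag-2026-10-21' \
      -H "Authorization: Bearer $ANTHROPIC_API_KEY" \
      -d "{\"read_only_repositories\": $1, \"repositories\": $2}"
}

# Usage: move acme/docs from read-only access to write access.
# set_bundle_repositories '[]' '["acme-labs/*", "acme/api", "acme/docs"]'
```

Sending only `repositories` in this situation is the case that the `repository_read_only` error describes.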

#### Path parameters

- `bundle_id: string`

  The Bundle's identifier, starting with `capp_`.

#### Headers

- `"anthropic-version": optional string`

  The version of the Claude API you want to use.

  Read more about versioning and our version history [here](https://platform.claude.com/docs/en/api/versioning?sdk=http).

- `"anthropic-beta": optional array of AnthropicBeta`

  This endpoint is in beta: requests must send `experimental-claude-tag-2026-10-21` in this header.

  - `string`

  - `"computer-use-2024-10-22"`

  - `"computer-use-2025-01-24"`

  - `"output-128k-2025-02-19"`

  - `"mcp-client-2025-04-04"`

  - `"mcp-client-2025-11-20"`

  - `"dev-full-thinking-2025-05-14"`

  - `"interleaved-thinking-2025-05-14"`

  - `"code-execution-2025-05-22"`

  - `"context-1m-2025-08-07"`

  - `"context-management-2025-06-27"`

  - `"model-context-window-exceeded-2025-08-26"`

  - `"fast-mode-2026-02-01"`

  - `"output-300k-2026-03-24"`

  - `"user-profiles-2026-03-24"`

  - `"user-profiles-2026-08-18"`

  - `"user-profiles-2026-09-04"`

  - `"advisor-tool-2026-03-01"`

  - `"managed-agents-2026-04-01"`

  - `"dreaming-2026-04-21"`

  - `"thinking-token-count-2026-05-13"`

  - `"server-side-fallback-2026-06-01"`

  - `"server-side-fallback-2026-07-01"`

  - `"fallback-credit-2026-06-01"`

  - `"fallback-credit-2026-07-01"`

  - `"agent-memory-2026-07-22"`

  - `"mid-conversation-tool-changes-2026-07-01"`

  - `"compact-2026-01-12"`

  - `"computer-use-2025-11-24"`

  - `"mcp-tunnels-2026-06-22"`

  - `"structured-outputs-2025-11-13"`

  - `"task-budgets-2026-03-13"`

  - `"thinking-display-updates-2026-08-18"`

  - `"mid-conversation-output-config-2026-07-01"`

  - `"thinking-binding-controls-2026-08-01"`

  - `"mid-conversation-system-clear-at-2026-08-21"`

  - `"compact-2026-09-04"`

  - `"inline-tools-2026-09-15"`

  - `"mcp-client-2026-09-15"`

  - `"ce-plugins-2026-09-01"`

  - `"spend-limit-reads-2026-09-26"`

  - `"telemetry-destinations-2026-08-11"`

  - `"webhooks-2026-10-07"`

  - `"admin-user-sign-out-2026-10-08"`

  - `"message-threads-2026-08-12"`

  - `"analytics-usage-cost-2026-08-24"`

  - `"experimental-claude-tag-2026-10-21"`

  - `"admin-ip-allowlist-2026-10-22"`

  - `"ce-claude-code-managed-settings-2026-10-06"`

  - `"ce-connectors-2026-09-16"`

  - `"ce-project-tags-2026-10-09"`

  - `"efs-2026-10-01"`

  - `"google-managed-data-controls-2026-09-01"`

  - `"mcp-client-2026-11-21"`

  - `"platform-efs-attestation-2026-11-05"`

  - `"resumption-2026-10-08"`

  - `"thinking-display-titles-2026-12-01"`

  - `"user-profiles-billing-2026-10-01"`

#### Body parameters

- `read_only_repositories: optional array of string or null`

  The complete list of repositories with read-only access. Each entry the update adds must have the form `owner/repo`. Order and letter case are ignored. If the update adds an entry, the list can hold at most 1,000 distinct entries. Null or an empty list clears it.

- `repositories: optional array of string or null`

  The complete list of repositories with write access, in the forms a read returns. Order and letter case are ignored. If the update adds an entry, the list can hold at most 1,000 distinct entries. Null or an empty list clears it.
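
A client can check the entry limit before it sends an update. A minimal sketch, assuming entries that differ only in letter case count once; `count_distinct` is a hypothetical helper.

```bash
# Hypothetical helper: count distinct non-blank entries on stdin.
# Assumption: entries that differ only in letter case count as one.
count_distinct() {
  awk 'NF && !seen[tolower($0)]++ { n++ } END { print n + 0 }'
}

count=$(printf '%s\n' 'acme/api' 'ACME/API' 'acme/docs' | count_distinct)
if [ "$count" -gt 1000 ]; then
  echo "too many entries: $count" >&2
else
  echo "ok: $count distinct entries"
fi
# ok: 2 distinct entries
```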

#### Returns

- `BetaClaudeTagBundleRepositories object`

  The GitHub repositories a Bundle grants Claude write access or read-only access to.

  - `type: "bundle_repositories"`

  - `bundle_id: string`

    The Bundle's identifier, starting with `capp_`.

  - `read_only_repositories: array of string`

    The repositories with read-only access, spelled and sorted like `repositories`. A repository with write access appears only in `repositories`.

  - `repositories: array of string`

    The repositories with write access. Each entry has the form `owner/repo`, or `owner/*` for every repository Claude's GitHub App reaches in that GitHub organization, and is prefixed with `host/` on a GitHub Enterprise host. Entries use GitHub's current spelling, and the list is sorted by code point after lowercasing.

#### Errors

Any method can also return the general [HTTP errors](https://platform.claude.com/docs/en/api/errors?sdk=http).

Each code below is the value of `error.details.error_code` in the response body.

- `bundle_attachment_not_supported` (HTTP status 400)

  The Bundle has an attachment this API does not support editing, so the Bundle can be changed only in claude.ai.

- `bundle_on_call` (HTTP status 400)

  This Bundle is managed in claude.ai and can't be changed through the API.

- `cmek_not_ruled_out` (HTTP status 400)

  The request is not supported for an organization that may use customer-managed encryption keys.

- `cmek_operation_unsupported` (HTTP status 400)

  The request is not supported for an organization that uses customer-managed encryption keys.

- `repository_limit_exceeded` (HTTP status 400)

  The update adds an entry, and the request or the Bundle would hold more entries than the limit allows.

- `repository_not_available` (HTTP status 400)

  An added entry does not name anything that is available to the organization.

- `repository_read_only` (HTTP status 400)

  An entry added to `repositories` would raise read-only access that the Bundle grants to write access, and the request omits `read_only_repositories`.

- `repository_renamed` (HTTP status 400)

  An added entry is a former name of a repository that is available to the organization.

- `repository_writable` (HTTP status 400)

  An entry added to `read_only_repositories` names a repository that the Bundle grants write access to, and the request omits `repositories`.

- `api_key_scope_missing` (HTTP status 403)

  The API key lacks the scope the request needs: `read:claude_tag` for a read, `write:claude_tag` for a change.

- `claude_tag_writes_not_enabled` (HTTP status 403)

  Changes through the Claude Tag API are not enabled for the organization.

- `compliance_configuration_restricted` (HTTP status 403)

  The organization's compliance configuration does not let Claude Tag store anything new.

- `organization_level_scoped_api_key_required` (HTTP status 403)

  The credential is not a scoped API key that is bound at the organization level.

- `remote_sessions_not_enabled` (HTTP status 403)

  Remote sessions are not enabled for the organization.

- `slack_channel_set_up_settings_conflict` (HTTP status 409)

  The request set up the channel, and something else then changed or removed it. None of `settings` was stored.

#### Example

```bash
curl https://api.anthropic.com/v1/organizations/claude_tag/bundles/$BUNDLE_ID/repositories \
    -H 'Content-Type: application/json' \
    -H 'anthropic-version: 2026-10-21' \
    -H 'anthropic-beta: experimental-claude-tag-2026-10-21' \
    -H "Authorization: Bearer $ANTHROPIC_API_KEY" \
    -d '{
          "read_only_repositories": [
            "acme/docs"
          ],
          "repositories": [
            "acme/api",
            "acme-labs/*"
          ]
        }'
```

##### Response (200)

```json
{
  "bundle_id": "capp_011CZkZjLP1cWxj5EtMmdgbq",
  "read_only_repositories": [
    "acme/docs"
  ],
  "repositories": [
    "acme/api",
    "acme-labs/*"
  ],
  "type": "bundle_repositories"
}
```
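
Because an omitted list is left unchanged, one list can be cleared without resending the other. A minimal sketch; `clear_read_only_repositories` is a hypothetical helper.

```bash
# Hypothetical helper: clear the read-only list.
# The body omits `repositories`, so write access stays as it is.
clear_read_only_repositories() {
  curl -sS "https://api.anthropic.com/v1/organizations/claude_tag/bundles/$BUNDLE_ID/repositories" \
      -H 'Content-Type: application/json' \
      -H 'anthropic-version: 2026-10-21' \
      -H 'anthropic-beta: experimental-claude-tag-2026-10-21' \
      -H "Authorization: Bearer $ANTHROPIC_API_KEY" \
      -d '{"read_only_repositories": null}'
}

# Usage:
# clear_read_only_repositories
```

Sending `[]` in place of `null` has the same effect.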

## Organization › Claude Tag › Bundles › Credentials

### List Bundle Credentials

**GET** `/v1/organizations/claude_tag/bundles/{bundle_id}/credentials`

List the credentials a Bundle holds, newest first by `created_at`. No secret is returned.

#### Path parameters

- `bundle_id: string`

  The Bundle's identifier, starting with `capp_`.

#### Query parameters

- `limit: optional number`

  Number of items to return per page, between 1 and 100. Defaults to 20.

  format: int32, maximum: 100

- `page: optional string`

  Opaque cursor from a previous response's `next_page`.

#### Headers

- `"anthropic-version": optional string`

  The version of the Claude API you want to use.

  Read more about versioning and our version history [here](https://platform.claude.com/docs/en/api/versioning?sdk=http).

- `"anthropic-beta": optional array of AnthropicBeta`

  This endpoint is in beta: requests must send `experimental-claude-tag-2026-10-21` in this header.

  - `string`

  - `"computer-use-2024-10-22"`

  - `"computer-use-2025-01-24"`

  - `"output-128k-2025-02-19"`

  - `"mcp-client-2025-04-04"`

  - `"mcp-client-2025-11-20"`

  - `"dev-full-thinking-2025-05-14"`

  - `"interleaved-thinking-2025-05-14"`

  - `"code-execution-2025-05-22"`

  - `"context-1m-2025-08-07"`

  - `"context-management-2025-06-27"`

  - `"model-context-window-exceeded-2025-08-26"`

  - `"fast-mode-2026-02-01"`

  - `"output-300k-2026-03-24"`

  - `"user-profiles-2026-03-24"`

  - `"user-profiles-2026-08-18"`

  - `"user-profiles-2026-09-04"`

  - `"advisor-tool-2026-03-01"`

  - `"managed-agents-2026-04-01"`

  - `"dreaming-2026-04-21"`

  - `"thinking-token-count-2026-05-13"`

  - `"server-side-fallback-2026-06-01"`

  - `"server-side-fallback-2026-07-01"`

  - `"fallback-credit-2026-06-01"`

  - `"fallback-credit-2026-07-01"`

  - `"agent-memory-2026-07-22"`

  - `"mid-conversation-tool-changes-2026-07-01"`

  - `"compact-2026-01-12"`

  - `"computer-use-2025-11-24"`

  - `"mcp-tunnels-2026-06-22"`

  - `"structured-outputs-2025-11-13"`

  - `"task-budgets-2026-03-13"`

  - `"thinking-display-updates-2026-08-18"`

  - `"mid-conversation-output-config-2026-07-01"`

  - `"thinking-binding-controls-2026-08-01"`

  - `"mid-conversation-system-clear-at-2026-08-21"`

  - `"compact-2026-09-04"`

  - `"inline-tools-2026-09-15"`

  - `"mcp-client-2026-09-15"`

  - `"ce-plugins-2026-09-01"`

  - `"spend-limit-reads-2026-09-26"`

  - `"telemetry-destinations-2026-08-11"`

  - `"webhooks-2026-10-07"`

  - `"admin-user-sign-out-2026-10-08"`

  - `"message-threads-2026-08-12"`

  - `"analytics-usage-cost-2026-08-24"`

  - `"experimental-claude-tag-2026-10-21"`

  - `"admin-ip-allowlist-2026-10-22"`

  - `"ce-claude-code-managed-settings-2026-10-06"`

  - `"ce-connectors-2026-09-16"`

  - `"ce-project-tags-2026-10-09"`

  - `"efs-2026-10-01"`

  - `"google-managed-data-controls-2026-09-01"`

  - `"mcp-client-2026-11-21"`

  - `"platform-efs-attestation-2026-11-05"`

  - `"resumption-2026-10-08"`

  - `"thinking-display-titles-2026-12-01"`

  - `"user-profiles-billing-2026-10-01"`

#### Returns

- `data: array of BetaClaudeTagBundleCredential`

  Credentials on this page, newest first.

  - `type: "bundle_credential"`

  - `id: string`

    The credential's identifier. Starts with `apc_`.

  - `allowed_hosts: array of string`

    The hosts the credential is sent to. An entry is a hostname, or `*.` followed by a domain, which covers the hosts under that domain and not the domain itself. Never empty.

  - `auth: BetaClaudeTagBundleCredentialAuth`

    How the credential authenticates.

    - `BetaClaudeTagBundleCredentialBearerAuth object`

      The credential sends fixed headers.

      - `type: "bearer"`

      - `headers: array of BetaClaudeTagBundleCredentialHeader`

        The headers it sends. Their values are never returned.

        - `name: string`

          The header's name.

    - `BetaClaudeTagBundleCredentialBasicAuth object`

      The credential sends a username and password by HTTP Basic authentication. Neither is returned.

      - `type: "basic"`

    - `BetaClaudeTagBundleCredentialAnthropicOIDCAuth object`

      A credential of the type `anthropic_oidc`, which is managed in claude.ai.

      - `type: "anthropic_oidc"`

    - `BetaClaudeTagBundleCredentialAWSSigV4Auth object`

      A credential of the type `aws_sigv4`, which is managed in claude.ai.

      - `type: "aws_sigv4"`

    - `BetaClaudeTagBundleCredentialBodyParamAuth object`

      A credential of the type `body_param`, which is managed in claude.ai.

      - `type: "body_param"`

    - `BetaClaudeTagBundleCredentialGCPServiceAccountKeyAuth object`

      An access token that Claude Tag gets with a Google Cloud service-account key.

      - `type: "gcp_service_account_key"`

      - `scope: string`

        The scope of its access tokens.

      - `subject: string or null`

        The email address of the Google Workspace user it acts as. Null when it acts as the service account.

    - `BetaClaudeTagBundleCredentialMCPOAuthAuth object`

      A credential of the type `mcp_oauth`, which is managed in claude.ai.

      - `type: "mcp_oauth"`

    - `BetaClaudeTagBundleCredentialOAuth2AuthorizationCodeAuth object`

      A credential of the type `oauth2_authorization_code`, which is managed in claude.ai.

      - `type: "oauth2_authorization_code"`

    - `BetaClaudeTagBundleCredentialOAuth2ClientCredentialsAuth object`

      A credential of the type `oauth2_client_credentials`, which is managed in claude.ai.

      - `type: "oauth2_client_credentials"`

    - `BetaClaudeTagBundleCredentialOAuth2JWTBearerAuth object`

      An access token that Claude Tag gets with a signed JWT (RFC 7523).

      - `type: "oauth2_jwt_bearer"`

      - `audience: string`

        The JWT's `aud` claim.

      - `issuer: string`

        The JWT's `iss` claim.

      - `jwt_lifetime_seconds: number`

        How many seconds each JWT is valid.

        format: int32

      - `scope: string or null`

        The JWT's `scope` claim. Null when it has none.

      - `subject: string or null`

        The JWT's `sub` claim. Null when it has none.

      - `token_endpoint: string`

        The URL that exchanges the JWT for an access token.

    - `BetaClaudeTagBundleCredentialGCPIAPAuth object`

      A credential of the type `gcp_iap`, which is managed in claude.ai.

      - `type: "gcp_iap"`

  - `bundle_id: string`

    The Bundle's identifier. Starts with `capp_`.

  - `created_at: string`

    Time the credential was created.

    format: date-time

  - `display_name: string`

    The credential's name. Always set.

  - `last_used_at: string or null`

    Time the credential was last sent. Null if it has never been sent. The value can lag behind the most recent use.

    format: date-time

  - `path_prefixes: array of string or null`

    The prefixes of the paths the credential is sent to. Empty when every path is allowed. Null when `read_only` is true.

  - `read_only: boolean`

    True when this API cannot update or delete the credential. A person must change it in claude.ai instead.

  - `updated_at: string`

    Time of the last change to the credential.

    format: date-time

- `next_page: string or null`

  Cursor for the next page. Null on the last page.
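
Fetching every credential means passing each `next_page` back as `page` until it is null. A minimal sketch, assuming the cursor contains no escaped quotes; `list_all_credentials` is a hypothetical helper.

```bash
# Hypothetical helper: print every page of the Bundle's credentials.
list_all_credentials() {
  page=''
  while :; do
    # Build the query parameters; add `page` only after the first request.
    set -- --data-urlencode 'limit=100'
    if [ -n "$page" ]; then
      set -- "$@" --data-urlencode "page=$page"
    fi
    # -G sends the parameters in the query string of a GET request.
    body=$(curl -sS --fail -G "$@" \
        "https://api.anthropic.com/v1/organizations/claude_tag/bundles/$BUNDLE_ID/credentials" \
        -H 'anthropic-version: 2026-10-21' \
        -H 'anthropic-beta: experimental-claude-tag-2026-10-21' \
        -H "Authorization: Bearer $ANTHROPIC_API_KEY") || return 1
    printf '%s\n' "$body"
    # A null next_page does not match the pattern, so `page` becomes empty.
    page=$(printf '%s\n' "$body" | sed -n 's/.*"next_page" *: *"\([^"]*\)".*/\1/p')
    if [ -z "$page" ]; then
      return 0
    fi
  done
}

# Usage:
# list_all_credentials
```

The cursor is opaque, so the sketch URL-encodes it and passes it back unchanged.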

#### Errors

Any method can also return the general [HTTP errors](https://platform.claude.com/docs/en/api/errors?sdk=http).

Each code below is the value of `error.details.error_code` in the response body.

- `api_key_scope_missing` (HTTP status 403)

  The API key lacks the scope the request needs: `read:claude_tag` for a read, `write:claude_tag` for a change.

- `claude_tag_writes_not_enabled` (HTTP status 403)

  Changes through the Claude Tag API are not enabled for the organization.

- `compliance_configuration_restricted` (HTTP status 403)

  The organization's compliance configuration does not let Claude Tag store anything new.

- `organization_level_scoped_api_key_required` (HTTP status 403)

  The credential is not a scoped API key that is bound at the organization level.

#### Example

```bash
curl https://api.anthropic.com/v1/organizations/claude_tag/bundles/$BUNDLE_ID/credentials \
    -H 'anthropic-version: 2026-10-21' \
    -H 'anthropic-beta: experimental-claude-tag-2026-10-21' \
    -H "Authorization: Bearer $ANTHROPIC_API_KEY"
```

##### Response (200)

```json
{
  "data": [
    {
      "id": "apc_01SvpyRQK3nN6eH9uhRA7n1q",
      "allowed_hosts": [
        "api.example.com"
      ],
      "auth": {
        "headers": [
          {
            "name": "Authorization"
          }
        ],
        "type": "bearer"
      },
      "bundle_id": "capp_011CZkZjLP1cWxj5EtMmdgbq",
      "created_at": "2026-12-09T18:00:00Z",
      "display_name": "Internal billing API",
      "last_used_at": null,
      "path_prefixes": [
        "/api/v1/"
      ],
      "read_only": false,
      "type": "bundle_credential",
      "updated_at": "2026-12-09T18:00:00Z"
    }
  ],
  "next_page": "next_page"
}
```

### Create Bundle Credential

**POST** `/v1/organizations/claude_tag/bundles/{bundle_id}/credentials`

Add a credential to a Bundle. Sessions that use the Bundle can then reach the credential's hosts and paths with any HTTP method, and Claude Tag adds the credential to those requests. In an Anthropic-hosted environment, this does not apply to Claude's fetch tool or to API requests and Git operations on GitHub.

The secret is not tested against the service, and no response returns it. You can retry the request after a timeout or a 5xx response: the retry returns 409 if the credential was already stored.
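
The retry rule can be sketched as follows. `create_credential`, the three-attempt cap, the 30-second timeout, and the one-second delay are assumptions.

```bash
# Hypothetical helper: create a credential from the JSON body in $1,
# retrying after a timeout or a 5xx response.
create_credential() {
  attempt=1
  while [ "$attempt" -le 3 ]; do  # assumption: at most three attempts
    # -w appends the HTTP status on its own line; it is 000 when no response arrived.
    response=$(curl -sS --max-time 30 -w '\n%{http_code}' \
        "https://api.anthropic.com/v1/organizations/claude_tag/bundles/$BUNDLE_ID/credentials" \
        -H 'Content-Type: application/json' \
        -H 'anthropic-version: 2026-10-21' \
        -H 'anthropic-beta: experimental-claude-tag-2026-10-21' \
        -H "Authorization: Bearer $ANTHROPIC_API_KEY" \
        -d "$1") || true
    code=$(printf '%s\n' "$response" | tail -n 1)
    case "$code" in
      200)
        echo 'created'
        return 0 ;;
      409)
        # A resent request returns 409 if the credential was stored. This code means
        # the Bundle has a credential with the same allowed_hosts and path_prefixes.
        if [ "$attempt" -gt 1 ] &&
            printf '%s\n' "$response" | grep -q '"credential_already_exists"'; then
          echo 'already stored'
          return 0
        fi
        break ;;
      000 | 5??)
        attempt=$((attempt + 1))
        sleep 1 ;;
      *)
        break ;;
    esac
  done
  printf '%s\n' "$response" >&2
  return 1
}
```

A 409 on the first attempt is treated as a failure, because it points to a conflict with a credential that the Bundle already held.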

#### Path parameters

- `bundle_id: string`

  The Bundle's identifier, starting with `capp_`.

#### Headers

- `"anthropic-version": optional string`

  The version of the Claude API you want to use.

  Read more about versioning and our version history [here](https://platform.claude.com/docs/en/api/versioning?sdk=http).

- `"anthropic-beta": optional array of AnthropicBeta`

  This endpoint is in beta: requests must send `experimental-claude-tag-2026-10-21` in this header.

  - `string`

  - `"computer-use-2024-10-22"`

  - `"computer-use-2025-01-24"`

  - `"output-128k-2025-02-19"`

  - `"mcp-client-2025-04-04"`

  - `"mcp-client-2025-11-20"`

  - `"dev-full-thinking-2025-05-14"`

  - `"interleaved-thinking-2025-05-14"`

  - `"code-execution-2025-05-22"`

  - `"context-1m-2025-08-07"`

  - `"context-management-2025-06-27"`

  - `"model-context-window-exceeded-2025-08-26"`

  - `"fast-mode-2026-02-01"`

  - `"output-300k-2026-03-24"`

  - `"user-profiles-2026-03-24"`

  - `"user-profiles-2026-08-18"`

  - `"user-profiles-2026-09-04"`

  - `"advisor-tool-2026-03-01"`

  - `"managed-agents-2026-04-01"`

  - `"dreaming-2026-04-21"`

  - `"thinking-token-count-2026-05-13"`

  - `"server-side-fallback-2026-06-01"`

  - `"server-side-fallback-2026-07-01"`

  - `"fallback-credit-2026-06-01"`

  - `"fallback-credit-2026-07-01"`

  - `"agent-memory-2026-07-22"`

  - `"mid-conversation-tool-changes-2026-07-01"`

  - `"compact-2026-01-12"`

  - `"computer-use-2025-11-24"`

  - `"mcp-tunnels-2026-06-22"`

  - `"structured-outputs-2025-11-13"`

  - `"task-budgets-2026-03-13"`

  - `"thinking-display-updates-2026-08-18"`

  - `"mid-conversation-output-config-2026-07-01"`

  - `"thinking-binding-controls-2026-08-01"`

  - `"mid-conversation-system-clear-at-2026-08-21"`

  - `"compact-2026-09-04"`

  - `"inline-tools-2026-09-15"`

  - `"mcp-client-2026-09-15"`

  - `"ce-plugins-2026-09-01"`

  - `"spend-limit-reads-2026-09-26"`

  - `"telemetry-destinations-2026-08-11"`

  - `"webhooks-2026-10-07"`

  - `"admin-user-sign-out-2026-10-08"`

  - `"message-threads-2026-08-12"`

  - `"analytics-usage-cost-2026-08-24"`

  - `"experimental-claude-tag-2026-10-21"`

  - `"admin-ip-allowlist-2026-10-22"`

  - `"ce-claude-code-managed-settings-2026-10-06"`

  - `"ce-connectors-2026-09-16"`

  - `"ce-project-tags-2026-10-09"`

  - `"efs-2026-10-01"`

  - `"google-managed-data-controls-2026-09-01"`

  - `"mcp-client-2026-11-21"`

  - `"platform-efs-attestation-2026-11-05"`

  - `"resumption-2026-10-08"`

  - `"thinking-display-titles-2026-12-01"`

  - `"user-profiles-billing-2026-10-01"`

#### Body parameters

- `allowed_hosts: array of string`

  The hosts to send the credential to. 1 to 100 entries. An entry is a hostname, or `*.` followed by a domain.

- `auth: BetaClaudeTagBundleCredentialAuthParam`

  How the credential authenticates.

  - `BetaClaudeTagBundleCredentialBearerAuthParam object`

    Send fixed headers. Each replaces a header of the same name that the session sent.

    - `type: "bearer"`

    - `headers: array of BetaClaudeTagBundleCredentialHeaderParam`

      The headers to send, 1 to 16.

      - `name: string`

        An HTTP header name, up to 128 bytes.

      - `value: string`

        The header's full value, including any scheme, as in `Bearer sk_...`. Up to 8,192 bytes. Never returned.

  - `BetaClaudeTagBundleCredentialBasicAuthParam object`

    Send a username and password by HTTP Basic authentication.

    - `type: "basic"`

    - `password: string`

      The password, up to 8,192 bytes. It can be empty. Never returned.

    - `username: string`

      The username, 1 to 512 bytes. Never returned.

  - `BetaClaudeTagBundleCredentialGCPServiceAccountKeyAuthParam object`

    Send an access token that Claude Tag gets with a Google Cloud service-account key.

    - `type: "gcp_service_account_key"`

    - `key: string`

      The JSON key file of a Google Cloud service account. Never returned.

    - `scope: string`

      One or more OAuth scopes, separated by spaces.

    - `subject: optional string or null`

      The email address of the Google Workspace user to act as. When null, the credential acts as the service account.

  - `BetaClaudeTagBundleCredentialOAuth2JWTBearerAuthParam object`

    Send an access token that Claude Tag gets with a signed JWT (RFC 7523).

    - `type: "oauth2_jwt_bearer"`

    - `audience: string`

      The JWT's `aud` claim.

    - `issuer: string`

      The JWT's `iss` claim.

    - `private_key: string`

      An unencrypted RSA private key in PEM format. Never returned.

    - `token_endpoint: string`

      The HTTPS URL that exchanges the JWT for an access token.

    - `jwt_lifetime_seconds: optional number or null`

      How many seconds each JWT is valid, 1 to 3,600. Defaults to 300.

      format: int32

    - `scope: optional string or null`

      The JWT's `scope` claim. Null sends none.

    - `subject: optional string or null`

      The JWT's `sub` claim. Null sends none.

- `display_name: string`

  A single-line name, up to 255 characters.

- `path_prefixes: optional array of string or null`

  The prefixes of the paths to send the credential to. Up to 8 entries of up to 128 bytes, each starting with `/`. Null or an empty list allows every path.
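
`private_key` and `key` carry multi-line file contents, which must be escaped to fit in a JSON string. A minimal sketch for an `oauth2_jwt_bearer` body, assuming the key file has no control characters other than newlines; both helpers, the hosts, the claims, and the display name are hypothetical.

```bash
# Hypothetical helper: escape a file's contents for use inside a JSON string.
# Escapes backslashes and quotes, then turns each line ending into \n.
json_escape_file() {
  sed -e 's/\\/\\\\/g' -e 's/"/\\"/g' "$1" | awk '{ printf "%s\\n", $0 }'
}

# Hypothetical helper: print a request body that embeds the PEM key file in $1.
# All hosts, claims, and names below are placeholder values.
jwt_bearer_body() {
  key=$(json_escape_file "$1")
  cat <<EOF
{
  "allowed_hosts": ["api.example.com"],
  "auth": {
    "type": "oauth2_jwt_bearer",
    "audience": "https://auth.example.com",
    "issuer": "example-client-id",
    "private_key": "$key",
    "token_endpoint": "https://auth.example.com/token",
    "jwt_lifetime_seconds": 300
  },
  "display_name": "Example JWT credential",
  "path_prefixes": ["/api/v1/"]
}
EOF
}

# Usage: pipe the body to curl and read it with -d @-
# jwt_bearer_body private_key.pem | curl ... -d @-
```

Reading the body from standard input keeps the key out of the command line. The same escaping applies to the `key` field of a `gcp_service_account_key` credential.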

#### Returns

- `BetaClaudeTagBundleCredential object`

  A secret a Bundle holds for an outside service. Claude Tag adds it to the requests that a session sends to that service, and does not give it to the session.

  - `type: "bundle_credential"`

  - `id: string`

    The credential's identifier. Starts with `apc_`.

  - `allowed_hosts: array of string`

    The hosts the credential is sent to. An entry is a hostname, or `*.` followed by a domain, which covers the hosts under that domain and not the domain itself. Never empty.

  - `auth: BetaClaudeTagBundleCredentialAuth`

    How the credential authenticates.

    - `BetaClaudeTagBundleCredentialBearerAuth object`

      The credential sends fixed headers.

      - `type: "bearer"`

      - `headers: array of BetaClaudeTagBundleCredentialHeader`

        The headers it sends. Their values are never returned.

        - `name: string`

          The header's name.

    - `BetaClaudeTagBundleCredentialBasicAuth object`

      The credential sends a username and password by HTTP Basic authentication. Neither is returned.

      - `type: "basic"`

    - `BetaClaudeTagBundleCredentialAnthropicOIDCAuth object`

      A credential of the type `anthropic_oidc`, which is managed in claude.ai.

      - `type: "anthropic_oidc"`

    - `BetaClaudeTagBundleCredentialAWSSigV4Auth object`

      A credential of the type `aws_sigv4`, which is managed in claude.ai.

      - `type: "aws_sigv4"`

    - `BetaClaudeTagBundleCredentialBodyParamAuth object`

      A credential of the type `body_param`, which is managed in claude.ai.

      - `type: "body_param"`

    - `BetaClaudeTagBundleCredentialGCPServiceAccountKeyAuth object`

      An access token that Claude Tag gets with a Google Cloud service-account key.

      - `type: "gcp_service_account_key"`

      - `scope: string`

        The scope of its access tokens.

      - `subject: string or null`

        The email address of the Google Workspace user it acts as. Null when it acts as the service account.

    - `BetaClaudeTagBundleCredentialMCPOAuthAuth object`

      A credential of the type `mcp_oauth`, which is managed in claude.ai.

      - `type: "mcp_oauth"`

    - `BetaClaudeTagBundleCredentialOAuth2AuthorizationCodeAuth object`

      A credential of the type `oauth2_authorization_code`, which is managed in claude.ai.

      - `type: "oauth2_authorization_code"`

    - `BetaClaudeTagBundleCredentialOAuth2ClientCredentialsAuth object`

      A credential of the type `oauth2_client_credentials`, which is managed in claude.ai.

      - `type: "oauth2_client_credentials"`

    - `BetaClaudeTagBundleCredentialOAuth2JWTBearerAuth object`

      An access token that Claude Tag gets with a signed JWT (RFC 7523).

      - `type: "oauth2_jwt_bearer"`

      - `audience: string`

        The JWT's `aud` claim.

      - `issuer: string`

        The JWT's `iss` claim.

      - `jwt_lifetime_seconds: number`

        How many seconds each JWT is valid.

        format: int32

      - `scope: string or null`

        The JWT's `scope` claim. Null when it has none.

      - `subject: string or null`

        The JWT's `sub` claim. Null when it has none.

      - `token_endpoint: string`

        The URL that exchanges the JWT for an access token.

    - `BetaClaudeTagBundleCredentialGCPIAPAuth object`

      A credential of the type `gcp_iap`, which is managed in claude.ai.

      - `type: "gcp_iap"`

  - `bundle_id: string`

    The Bundle's identifier. Starts with `capp_`.

  - `created_at: string`

    Time the credential was created.

    format: date-time

  - `display_name: string`

    The credential's name. Always set.

  - `last_used_at: string or null`

    Time the credential was last sent. Null if it has never been sent. The value can lag behind the most recent use.

    format: date-time

  - `path_prefixes: array of string or null`

    The prefixes of the paths the credential is sent to. Empty when every path is allowed. Null when `read_only` is true.

  - `read_only: boolean`

    True when this API cannot update or delete the credential. A person must change it in claude.ai instead.

  - `updated_at: string`

    Time of the last change to the credential.

    format: date-time
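
The `allowed_hosts` and `path_prefixes` rules can be sketched as two checks. This models the documented behavior and is not Claude Tag's matcher. It assumes lowercase hosts, that `*.` covers subdomains at any depth, and that prefixes match literally; both helpers are hypothetical.

```bash
# Hypothetical helper: succeed if the allowed_hosts entry $1 covers the host $2.
host_matches() {
  case "$1" in
    '*.'*)
      suffix=${1#?}  # drop the leading *, leaving .domain
      # Assumption: any depth of subdomain matches; the bare domain does not.
      case "$2" in
        ?*"$suffix") return 0 ;;
        *) return 1 ;;
      esac ;;
    *) [ "$1" = "$2" ] ;;
  esac
}

# Hypothetical helper: succeed if the path $1 starts with any prefix in the
# remaining arguments. No prefixes means every path is allowed.
path_allowed() {
  request_path=$1
  shift
  if [ "$#" -eq 0 ]; then
    return 0
  fi
  for prefix in "$@"; do
    case "$request_path" in
      "$prefix"*) return 0 ;;
    esac
  done
  return 1
}

host_matches '*.example.com' 'api.example.com' && echo 'covered'      # covered
host_matches '*.example.com' 'example.com' || echo 'not covered'      # not covered
path_allowed '/api/v1/invoices' '/api/v1/' && echo 'allowed'          # allowed
```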

#### Errors

Any method can also return the general [HTTP errors](https://platform.claude.com/docs/en/api/errors?sdk=http).

Each code below is the value of `error.details.error_code` in the response body.

- `bundle_attachment_not_supported` (HTTP status 400)

  The Bundle has an attachment this API does not support editing, so the Bundle can be changed only in claude.ai.

- `bundle_on_call` (HTTP status 400)

  This Bundle is managed in claude.ai and can't be changed through the API.

- `cmek_not_ruled_out` (HTTP status 400)

  The request is not supported for an organization that may use customer-managed encryption keys.

- `cmek_operation_unsupported` (HTTP status 400)

  The request is not supported for an organization that uses customer-managed encryption keys.

- `credential_auth_required` (HTTP status 400)

  The update omits the secret, but it lets the credential match a request that it did not match before or changes a setting in `auth`.

- `credential_host_not_allowed` (HTTP status 400)

  The request includes a host that no credential may reach.

- `credential_host_restricted` (HTTP status 400)

  The organization has a network rule that blocks requests to a host in the request or requires approval for them.

- `credential_limit_exceeded` (HTTP status 400)

  The Bundle already holds the maximum number of credentials. Only a create request returns this error.

- `api_key_scope_missing` (HTTP status 403)

  The API key lacks the scope the request needs: `read:claude_tag` for a read, `write:claude_tag` for a change.

- `claude_tag_writes_not_enabled` (HTTP status 403)

  Changes through the Claude Tag API are not enabled for the organization.

- `compliance_configuration_restricted` (HTTP status 403)

  The organization's compliance configuration does not let Claude Tag store anything new.

- `organization_level_scoped_api_key_required` (HTTP status 403)

  The request was not authenticated with a scoped API key that is bound at the organization level.

- `remote_sessions_not_enabled` (HTTP status 403)

  Remote sessions are not enabled for the organization.

- `credential_already_exists` (HTTP status 409)

  Another credential of the Bundle has the same `allowed_hosts` and `path_prefixes`.

- `credential_host_in_use` (HTTP status 409)

  `allowed_hosts` covers a host that a read-only credential of the Bundle also covers.
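
A client can branch on `error.details.error_code` rather than on the HTTP status alone. The following is a minimal sketch, assuming `error_code` appears once in the body; the helpers `error_code` and `next_step`, the grouping of codes, and the trimmed sample body are illustrative and not part of the API.

```bash
# Hypothetical helper: print error.details.error_code from a body on stdin.
# Assumption: "error_code" appears once in the JSON body.
error_code() {
  sed -n 's/.*"error_code"[[:space:]]*:[[:space:]]*"\([^"]*\)".*/\1/p' | head -n 1
}

# Hypothetical helper: suggest a next step for a code. The grouping is a suggestion.
next_step() {
  case "$1" in
    credential_auth_required)
      echo "resend with the secret" ;;
    credential_already_exists | credential_host_in_use)
      echo "resolve the overlap with another credential" ;;
    bundle_attachment_not_supported | bundle_on_call)
      echo "change the Bundle in claude.ai" ;;
    api_key_scope_missing | organization_level_scoped_api_key_required)
      echo "use a different API key" ;;
    "")
      echo "see the general HTTP errors" ;;
    *)
      echo "see the error list for $1" ;;
  esac
}

# Trimmed sample body that keeps only the path to error_code.
body='{"error": {"details": {"error_code": "credential_already_exists"}}}'
next_step "$(printf '%s\n' "$body" | error_code)"
# prints: resolve the overlap with another credential
```

The `sed` extraction keeps the sketch dependency-free; a JSON parser is sturdier in production.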

#### Example

```bash
curl https://api.anthropic.com/v1/organizations/claude_tag/bundles/$BUNDLE_ID/credentials \
    -H 'Content-Type: application/json' \
    -H 'anthropic-version: 2026-10-21' \
    -H 'anthropic-beta: experimental-claude-tag-2026-10-21' \
    -H "Authorization: Bearer $ANTHROPIC_API_KEY" \
    -d '{
          "allowed_hosts": [
            "api.example.com"
          ],
          "auth": {
            "headers": [
              {
                "name": "Authorization",
                "value": "Bearer YOUR_TOKEN"
              }
            ],
            "type": "bearer"
          },
          "display_name": "Internal billing API",
          "path_prefixes": [
            "/api/v1/"
          ]
        }'
```

##### Response (200)

```json
{
  "id": "apc_01SvpyRQK3nN6eH9uhRA7n1q",
  "allowed_hosts": [
    "api.example.com"
  ],
  "auth": {
    "headers": [
      {
        "name": "Authorization"
      }
    ],
    "type": "bearer"
  },
  "bundle_id": "capp_011CZkZjLP1cWxj5EtMmdgbq",
  "created_at": "2026-12-09T18:00:00Z",
  "display_name": "Internal billing API",
  "last_used_at": null,
  "path_prefixes": [
    "/api/v1/"
  ],
  "read_only": false,
  "type": "bundle_credential",
  "updated_at": "2026-12-09T18:00:00Z"
}
```

### Get Bundle Credential

**GET** `/v1/organizations/claude_tag/bundles/{bundle_id}/credentials/{credential_id}`

Get one credential of a Bundle. No secret is returned.

#### Path parameters

- `bundle_id: string`

  The Bundle's identifier, starting with `capp_`.

- `credential_id: string`

  The credential's identifier, starting with `apc_`.

#### Headers

- `"anthropic-version": optional string`

  The version of the Claude API you want to use.

  Read more about versioning and our version history [here](https://platform.claude.com/docs/en/api/versioning?sdk=http).

- `"anthropic-beta": optional array of AnthropicBeta`

  This endpoint is in beta: requests must send `experimental-claude-tag-2026-10-21` in this header.

  - `string`

  - `"computer-use-2024-10-22"`

  - `"computer-use-2025-01-24"`

  - `"output-128k-2025-02-19"`

  - `"mcp-client-2025-04-04"`

  - `"mcp-client-2025-11-20"`

  - `"dev-full-thinking-2025-05-14"`

  - `"interleaved-thinking-2025-05-14"`

  - `"code-execution-2025-05-22"`

  - `"context-1m-2025-08-07"`

  - `"context-management-2025-06-27"`

  - `"model-context-window-exceeded-2025-08-26"`

  - `"fast-mode-2026-02-01"`

  - `"output-300k-2026-03-24"`

  - `"user-profiles-2026-03-24"`

  - `"user-profiles-2026-08-18"`

  - `"user-profiles-2026-09-04"`

  - `"advisor-tool-2026-03-01"`

  - `"managed-agents-2026-04-01"`

  - `"dreaming-2026-04-21"`

  - `"thinking-token-count-2026-05-13"`

  - `"server-side-fallback-2026-06-01"`

  - `"server-side-fallback-2026-07-01"`

  - `"fallback-credit-2026-06-01"`

  - `"fallback-credit-2026-07-01"`

  - `"agent-memory-2026-07-22"`

  - `"mid-conversation-tool-changes-2026-07-01"`

  - `"compact-2026-01-12"`

  - `"computer-use-2025-11-24"`

  - `"mcp-tunnels-2026-06-22"`

  - `"structured-outputs-2025-11-13"`

  - `"task-budgets-2026-03-13"`

  - `"thinking-display-updates-2026-08-18"`

  - `"mid-conversation-output-config-2026-07-01"`

  - `"thinking-binding-controls-2026-08-01"`

  - `"mid-conversation-system-clear-at-2026-08-21"`

  - `"compact-2026-09-04"`

  - `"inline-tools-2026-09-15"`

  - `"mcp-client-2026-09-15"`

  - `"ce-plugins-2026-09-01"`

  - `"spend-limit-reads-2026-09-26"`

  - `"telemetry-destinations-2026-08-11"`

  - `"webhooks-2026-10-07"`

  - `"admin-user-sign-out-2026-10-08"`

  - `"message-threads-2026-08-12"`

  - `"analytics-usage-cost-2026-08-24"`

  - `"experimental-claude-tag-2026-10-21"`

  - `"admin-ip-allowlist-2026-10-22"`

  - `"ce-claude-code-managed-settings-2026-10-06"`

  - `"ce-connectors-2026-09-16"`

  - `"ce-project-tags-2026-10-09"`

  - `"efs-2026-10-01"`

  - `"google-managed-data-controls-2026-09-01"`

  - `"mcp-client-2026-11-21"`

  - `"platform-efs-attestation-2026-11-05"`

  - `"resumption-2026-10-08"`

  - `"thinking-display-titles-2026-12-01"`

  - `"user-profiles-billing-2026-10-01"`

#### Returns

- `BetaClaudeTagBundleCredential object`

  A secret that a Bundle holds for an outside service. Claude Tag adds it to the requests that a session sends to that service, without giving it to the session.

  - `type: "bundle_credential"`

  - `id: string`

    The credential's identifier. Starts with `apc_`.

  - `allowed_hosts: array of string`

    The hosts the credential is sent to. Each entry is a hostname, or `*.` followed by a domain, which covers the hosts under that domain but not the domain itself. Never empty.

  - `auth: BetaClaudeTagBundleCredentialAuth`

    How the credential authenticates.

    - `BetaClaudeTagBundleCredentialBearerAuth object`

      The credential sends fixed headers.

      - `type: "bearer"`

      - `headers: array of BetaClaudeTagBundleCredentialHeader`

        The headers it sends. Their values are never returned.

        - `name: string`

          The header's name.

    - `BetaClaudeTagBundleCredentialBasicAuth object`

      The credential sends a username and password by HTTP Basic authentication. Neither is returned.

      - `type: "basic"`

    - `BetaClaudeTagBundleCredentialAnthropicOIDCAuth object`

      A credential of the type `anthropic_oidc`, which is managed in claude.ai.

      - `type: "anthropic_oidc"`

    - `BetaClaudeTagBundleCredentialAWSSigV4Auth object`

      A credential of the type `aws_sigv4`, which is managed in claude.ai.

      - `type: "aws_sigv4"`

    - `BetaClaudeTagBundleCredentialBodyParamAuth object`

      A credential of the type `body_param`, which is managed in claude.ai.

      - `type: "body_param"`

    - `BetaClaudeTagBundleCredentialGCPServiceAccountKeyAuth object`

      The credential sends an access token that Claude Tag gets with a Google Cloud service-account key.

      - `type: "gcp_service_account_key"`

      - `scope: string`

        The scope of its access tokens.

      - `subject: string or null`

        The email address of the Google Workspace user it acts as. Null when it acts as the service account.

    - `BetaClaudeTagBundleCredentialMCPOAuthAuth object`

      A credential of the type `mcp_oauth`, which is managed in claude.ai.

      - `type: "mcp_oauth"`

    - `BetaClaudeTagBundleCredentialOAuth2AuthorizationCodeAuth object`

      A credential of the type `oauth2_authorization_code`, which is managed in claude.ai.

      - `type: "oauth2_authorization_code"`

    - `BetaClaudeTagBundleCredentialOAuth2ClientCredentialsAuth object`

      A credential of the type `oauth2_client_credentials`, which is managed in claude.ai.

      - `type: "oauth2_client_credentials"`

    - `BetaClaudeTagBundleCredentialOAuth2JWTBearerAuth object`

      The credential sends an access token that Claude Tag gets with a signed JWT (RFC 7523).

      - `type: "oauth2_jwt_bearer"`

      - `audience: string`

        The JWT's `aud` claim.

      - `issuer: string`

        The JWT's `iss` claim.

      - `jwt_lifetime_seconds: number`

        How many seconds each JWT is valid.

        format: int32

      - `scope: string or null`

        The JWT's `scope` claim. Null when it has none.

      - `subject: string or null`

        The JWT's `sub` claim. Null when it has none.

      - `token_endpoint: string`

        The URL that exchanges the JWT for an access token.

    - `BetaClaudeTagBundleCredentialGCPIAPAuth object`

      A credential of the type `gcp_iap`, which is managed in claude.ai.

      - `type: "gcp_iap"`

  - `bundle_id: string`

    The Bundle's identifier. Starts with `capp_`.

  - `created_at: string`

    Time the credential was created.

    format: date-time

  - `display_name: string`

    The credential's name. Always set.

  - `last_used_at: string or null`

    Time the credential was last sent. Null if it has never been sent. This value can lag behind the most recent use.

    format: date-time

  - `path_prefixes: array of string or null`

    The prefixes of the paths the credential is sent to. Empty when every path is allowed. Null when `read_only` is true.

  - `read_only: boolean`

    True when this API cannot update or delete the credential. Change a read-only credential in claude.ai instead.

  - `updated_at: string`

    Time of the last change to the credential.

    format: date-time
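
The `allowed_hosts` and `path_prefixes` rules above can be approximated locally to predict which requests a credential covers. This is a sketch of the stated rules, not Claude Tag's matcher: `host_matches` and `path_matches` are hypothetical helpers. A `*.` entry covers subdomains at any depth.

```bash
# Hypothetical helper: does host $1 match the allowed_hosts entry $2?
host_matches() {
  case "$2" in
    '*.'*)
      suffix=${2#\*} # "*.example.com" becomes ".example.com"
      # Any depth of subdomain matches; the bare domain does not.
      case "$1" in ?*"$suffix") return 0 ;; esac
      ;;
    *)
      if [ "$1" = "$2" ]; then return 0; fi
      ;;
  esac
  return 1
}

# Hypothetical helper: does path $1 start with one of the remaining arguments?
path_matches() {
  path=$1
  shift
  if [ "$#" -eq 0 ]; then return 0; fi # an empty list allows every path
  for prefix in "$@"; do
    case "$path" in "$prefix"*) return 0 ;; esac
  done
  return 1
}

host_matches api.example.com '*.example.com' && echo "subdomain: covered"
host_matches example.com '*.example.com' || echo "bare domain: not covered"
path_matches /api/v1/invoices /api/v1/ && echo "path: covered"
```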

#### Errors

Any method can also return the general [HTTP errors](https://platform.claude.com/docs/en/api/errors?sdk=http).

Each code below is the value of `error.details.error_code` in the response body.

- `api_key_scope_missing` (HTTP status 403)

  The API key lacks the scope the request needs: `read:claude_tag` for a read, `write:claude_tag` for a change.

- `claude_tag_writes_not_enabled` (HTTP status 403)

  Changes through the Claude Tag API are not enabled for the organization.

- `compliance_configuration_restricted` (HTTP status 403)

  The organization's compliance configuration does not let Claude Tag store anything new.

- `organization_level_scoped_api_key_required` (HTTP status 403)

  The request was not authenticated with a scoped API key that is bound at the organization level.

#### Example

```bash
curl https://api.anthropic.com/v1/organizations/claude_tag/bundles/$BUNDLE_ID/credentials/$CREDENTIAL_ID \
    -H 'anthropic-version: 2026-10-21' \
    -H 'anthropic-beta: experimental-claude-tag-2026-10-21' \
    -H "Authorization: Bearer $ANTHROPIC_API_KEY"
```

##### Response (200)

```json
{
  "id": "apc_01SvpyRQK3nN6eH9uhRA7n1q",
  "allowed_hosts": [
    "api.example.com"
  ],
  "auth": {
    "headers": [
      {
        "name": "Authorization"
      }
    ],
    "type": "bearer"
  },
  "bundle_id": "capp_011CZkZjLP1cWxj5EtMmdgbq",
  "created_at": "2026-12-09T18:00:00Z",
  "display_name": "Internal billing API",
  "last_used_at": null,
  "path_prefixes": [
    "/api/v1/"
  ],
  "read_only": false,
  "type": "bundle_credential",
  "updated_at": "2026-12-09T18:00:00Z"
}
```

### Update Bundle Credential

**POST** `/v1/organizations/claude_tag/bundles/{bundle_id}/credentials/{credential_id}`

Change a credential of a Bundle. The credential keeps its identifier. Omitted fields are unchanged, and if any field is refused, no field is stored. You must include the secret if the update changes a setting in `auth` or lets the credential match requests that it did not match before. A credential whose `read_only` is true can be changed only in claude.ai.
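
Adding a host lets the credential match new requests, so the secret has to be sent again. A minimal sketch for a `bearer` credential, assuming the token contains no quotes or backslashes; `widen_hosts` and `billing.example.com` are hypothetical names.

```bash
# Hypothetical helper. Arguments: bundle ID, credential ID, token.
# Assumption: the token needs no JSON escaping.
widen_hosts() {
  # -d @- reads the body from stdin and makes the request a POST.
  curl "https://api.anthropic.com/v1/organizations/claude_tag/bundles/$1/credentials/$2" \
      -H 'Content-Type: application/json' \
      -H 'anthropic-version: 2026-10-21' \
      -H 'anthropic-beta: experimental-claude-tag-2026-10-21' \
      -H "Authorization: Bearer $ANTHROPIC_API_KEY" \
      -d @- <<JSON
{
  "allowed_hosts": ["api.example.com", "billing.example.com"],
  "auth": {
    "type": "bearer",
    "headers": [{"name": "Authorization", "value": "Bearer $3"}]
  }
}
JSON
}
```

Call it as `widen_hosts "$BUNDLE_ID" "$CREDENTIAL_ID" "$SERVICE_TOKEN"`, where `SERVICE_TOKEN` is a hypothetical variable that holds the outside service's token. The existing host is listed again because `allowed_hosts` is sent as the whole list.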

#### Path parameters

- `bundle_id: string`

  The Bundle's identifier, starting with `capp_`.

- `credential_id: string`

  The credential's identifier, starting with `apc_`.

#### Headers

- `"anthropic-version": optional string`

  The version of the Claude API you want to use.

  Read more about versioning and our version history [here](https://platform.claude.com/docs/en/api/versioning?sdk=http).

- `"anthropic-beta": optional array of AnthropicBeta`

  This endpoint is in beta: requests must send `experimental-claude-tag-2026-10-21` in this header.

  - `string`

  - `"computer-use-2024-10-22"`

  - `"computer-use-2025-01-24"`

  - `"output-128k-2025-02-19"`

  - `"mcp-client-2025-04-04"`

  - `"mcp-client-2025-11-20"`

  - `"dev-full-thinking-2025-05-14"`

  - `"interleaved-thinking-2025-05-14"`

  - `"code-execution-2025-05-22"`

  - `"context-1m-2025-08-07"`

  - `"context-management-2025-06-27"`

  - `"model-context-window-exceeded-2025-08-26"`

  - `"fast-mode-2026-02-01"`

  - `"output-300k-2026-03-24"`

  - `"user-profiles-2026-03-24"`

  - `"user-profiles-2026-08-18"`

  - `"user-profiles-2026-09-04"`

  - `"advisor-tool-2026-03-01"`

  - `"managed-agents-2026-04-01"`

  - `"dreaming-2026-04-21"`

  - `"thinking-token-count-2026-05-13"`

  - `"server-side-fallback-2026-06-01"`

  - `"server-side-fallback-2026-07-01"`

  - `"fallback-credit-2026-06-01"`

  - `"fallback-credit-2026-07-01"`

  - `"agent-memory-2026-07-22"`

  - `"mid-conversation-tool-changes-2026-07-01"`

  - `"compact-2026-01-12"`

  - `"computer-use-2025-11-24"`

  - `"mcp-tunnels-2026-06-22"`

  - `"structured-outputs-2025-11-13"`

  - `"task-budgets-2026-03-13"`

  - `"thinking-display-updates-2026-08-18"`

  - `"mid-conversation-output-config-2026-07-01"`

  - `"thinking-binding-controls-2026-08-01"`

  - `"mid-conversation-system-clear-at-2026-08-21"`

  - `"compact-2026-09-04"`

  - `"inline-tools-2026-09-15"`

  - `"mcp-client-2026-09-15"`

  - `"ce-plugins-2026-09-01"`

  - `"spend-limit-reads-2026-09-26"`

  - `"telemetry-destinations-2026-08-11"`

  - `"webhooks-2026-10-07"`

  - `"admin-user-sign-out-2026-10-08"`

  - `"message-threads-2026-08-12"`

  - `"analytics-usage-cost-2026-08-24"`

  - `"experimental-claude-tag-2026-10-21"`

  - `"admin-ip-allowlist-2026-10-22"`

  - `"ce-claude-code-managed-settings-2026-10-06"`

  - `"ce-connectors-2026-09-16"`

  - `"ce-project-tags-2026-10-09"`

  - `"efs-2026-10-01"`

  - `"google-managed-data-controls-2026-09-01"`

  - `"mcp-client-2026-11-21"`

  - `"platform-efs-attestation-2026-11-05"`

  - `"resumption-2026-10-08"`

  - `"thinking-display-titles-2026-12-01"`

  - `"user-profiles-billing-2026-10-01"`

#### Body parameters

- `allowed_hosts: optional array of string`

  The complete list of hosts to send the credential to, 1 to 100 entries. It replaces the current list. Each entry is a hostname, or `*.` followed by a domain.

- `auth: optional BetaClaudeTagBundleCredentialAuthUpdate`

  How the credential authenticates. Its `type` must match the credential's current type. For `bearer` and `basic`, the value you send replaces the whole object. For `gcp_service_account_key` and `oauth2_jwt_bearer`, a field left out is unchanged.

  - `BetaClaudeTagBundleCredentialBearerAuthParam object`

    Send fixed headers. Each replaces a header of the same name that the session sent.

    - `type: "bearer"`

    - `headers: array of BetaClaudeTagBundleCredentialHeaderParam`

      The headers to send, 1 to 16.

      - `name: string`

        An HTTP header name, up to 128 bytes.

      - `value: string`

        The header's full value, including any scheme, as in `Bearer sk_...`. Up to 8,192 bytes. Never returned.

  - `BetaClaudeTagBundleCredentialBasicAuthParam object`

    Send a username and password by HTTP Basic authentication.

    - `type: "basic"`

    - `password: string`

      The password, up to 8,192 bytes. It can be empty. Never returned.

    - `username: string`

      The username, 1 to 512 bytes. Never returned.

  - `BetaClaudeTagBundleCredentialGCPServiceAccountKeyAuthUpdate object`

    Send an access token that Claude Tag gets with a Google Cloud service-account key. A field left out is unchanged.

    - `type: "gcp_service_account_key"`

    - `key: optional string`

      The JSON key file of a Google Cloud service account. Required when the update changes another field of `auth` or lets the credential match requests that it did not match before. Never returned.

    - `scope: optional string`

      One or more OAuth scopes, separated by spaces.

    - `subject: optional string or null`

      The email address of the Google Workspace user to act as. Null makes the credential act as the service account.

  - `BetaClaudeTagBundleCredentialOAuth2JWTBearerAuthUpdate object`

    Send an access token that Claude Tag gets with a signed JWT (RFC 7523). A field left out is unchanged.

    - `type: "oauth2_jwt_bearer"`

    - `audience: optional string`

      The JWT's `aud` claim.

    - `issuer: optional string`

      The JWT's `iss` claim.

    - `jwt_lifetime_seconds: optional number or null`

      How many seconds each JWT is valid, 1 to 3,600. Null resets it to 300.

      format: int32

    - `private_key: optional string`

      An unencrypted RSA private key in PEM format. Required when the update changes another field of `auth` or lets the credential match requests that it did not match before. A new key sent alone keeps the current `token_endpoint`, so check that URL first. Never returned.

    - `scope: optional string or null`

      The JWT's `scope` claim. Null omits the claim.

    - `subject: optional string or null`

      The JWT's `sub` claim. Null omits the claim.

    - `token_endpoint: optional string`

      The HTTPS URL that exchanges the JWT for an access token.

- `display_name: optional string`

  A single-line name, up to 255 characters.

- `path_prefixes: optional array of string or null`

  The complete list of path prefixes to send the credential to. It replaces the current list. Up to 8 entries of up to 128 bytes, each starting with `/`. Null or an empty list allows every path.
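
Because one refused field means no field is stored, it can help to check the documented limits before sending. A partial sketch that covers two fields; `valid_path_prefixes` and `valid_jwt_lifetime` are hypothetical helpers, and the API may apply further checks.

```bash
# Hypothetical helper: up to 8 entries of up to 128 bytes, each starting with "/".
valid_path_prefixes() {
  [ "$#" -le 8 ] || return 1
  for prefix in "$@"; do
    case "$prefix" in
      /*) ;;
      *) return 1 ;;
    esac
    bytes=$(printf '%s' "$prefix" | wc -c | tr -d ' ') # bytes, not characters
    [ "$bytes" -le 128 ] || return 1
  done
  return 0
}

# Hypothetical helper: a whole number of seconds from 1 to 3,600.
valid_jwt_lifetime() {
  case "$1" in
    '' | *[!0-9]*) return 1 ;;
  esac
  [ "$1" -ge 1 ] && [ "$1" -le 3600 ]
}

valid_path_prefixes /api/v1/ /health && echo "path_prefixes ok"
valid_jwt_lifetime 7200 || echo "jwt_lifetime_seconds out of range"
```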

#### Returns

- `BetaClaudeTagBundleCredential object`

  A secret that a Bundle holds for an outside service. Claude Tag adds it to the requests that a session sends to that service, without giving it to the session.

  - `type: "bundle_credential"`

  - `id: string`

    The credential's identifier. Starts with `apc_`.

  - `allowed_hosts: array of string`

    The hosts the credential is sent to. Each entry is a hostname, or `*.` followed by a domain, which covers the hosts under that domain but not the domain itself. Never empty.

  - `auth: BetaClaudeTagBundleCredentialAuth`

    How the credential authenticates.

    - `BetaClaudeTagBundleCredentialBearerAuth object`

      The credential sends fixed headers.

      - `type: "bearer"`

      - `headers: array of BetaClaudeTagBundleCredentialHeader`

        The headers it sends. Their values are never returned.

        - `name: string`

          The header's name.

    - `BetaClaudeTagBundleCredentialBasicAuth object`

      The credential sends a username and password by HTTP Basic authentication. Neither is returned.

      - `type: "basic"`

    - `BetaClaudeTagBundleCredentialAnthropicOIDCAuth object`

      A credential of the type `anthropic_oidc`, which is managed in claude.ai.

      - `type: "anthropic_oidc"`

    - `BetaClaudeTagBundleCredentialAWSSigV4Auth object`

      A credential of the type `aws_sigv4`, which is managed in claude.ai.

      - `type: "aws_sigv4"`

    - `BetaClaudeTagBundleCredentialBodyParamAuth object`

      A credential of the type `body_param`, which is managed in claude.ai.

      - `type: "body_param"`

    - `BetaClaudeTagBundleCredentialGCPServiceAccountKeyAuth object`

      The credential sends an access token that Claude Tag gets with a Google Cloud service-account key.

      - `type: "gcp_service_account_key"`

      - `scope: string`

        The scope of its access tokens.

      - `subject: string or null`

        The email address of the Google Workspace user it acts as. Null when it acts as the service account.

    - `BetaClaudeTagBundleCredentialMCPOAuthAuth object`

      A credential of the type `mcp_oauth`, which is managed in claude.ai.

      - `type: "mcp_oauth"`

    - `BetaClaudeTagBundleCredentialOAuth2AuthorizationCodeAuth object`

      A credential of the type `oauth2_authorization_code`, which is managed in claude.ai.

      - `type: "oauth2_authorization_code"`

    - `BetaClaudeTagBundleCredentialOAuth2ClientCredentialsAuth object`

      A credential of the type `oauth2_client_credentials`, which is managed in claude.ai.

      - `type: "oauth2_client_credentials"`

    - `BetaClaudeTagBundleCredentialOAuth2JWTBearerAuth object`

      The credential sends an access token that Claude Tag gets with a signed JWT (RFC 7523).

      - `type: "oauth2_jwt_bearer"`

      - `audience: string`

        The JWT's `aud` claim.

      - `issuer: string`

        The JWT's `iss` claim.

      - `jwt_lifetime_seconds: number`

        How many seconds each JWT is valid.

        format: int32

      - `scope: string or null`

        The JWT's `scope` claim. Null when it has none.

      - `subject: string or null`

        The JWT's `sub` claim. Null when it has none.

      - `token_endpoint: string`

        The URL that exchanges the JWT for an access token.

    - `BetaClaudeTagBundleCredentialGCPIAPAuth object`

      A credential of the type `gcp_iap`, which is managed in claude.ai.

      - `type: "gcp_iap"`

  - `bundle_id: string`

    The Bundle's identifier. Starts with `capp_`.

  - `created_at: string`

    Time the credential was created.

    format: date-time

  - `display_name: string`

    The credential's name. Always set.

  - `last_used_at: string or null`

    Time the credential was last sent. Null if it has never been sent. This value can lag behind the most recent use.

    format: date-time

  - `path_prefixes: array of string or null`

    The prefixes of the paths the credential is sent to. Empty when every path is allowed. Null when `read_only` is true.

  - `read_only: boolean`

    True when this API cannot update or delete the credential. Change a read-only credential in claude.ai instead.

  - `updated_at: string`

    Time of the last change to the credential.

    format: date-time

#### Errors

Any method can also return the general [HTTP errors](https://platform.claude.com/docs/en/api/errors?sdk=http).

Each code below is the value of `error.details.error_code` in the response body.

- `bundle_attachment_not_supported` (HTTP status 400)

  The Bundle has an attachment this API does not support editing, so the Bundle can be changed only in claude.ai.

- `bundle_on_call` (HTTP status 400)

  The Bundle is managed in claude.ai and cannot be changed through the API.

- `cmek_not_ruled_out` (HTTP status 400)

  The request is not supported for an organization that may use customer-managed encryption keys.

- `cmek_operation_unsupported` (HTTP status 400)

  The request is not supported for an organization that uses customer-managed encryption keys.

- `credential_auth_required` (HTTP status 400)

  The update omits the secret, but it lets the credential match a request that it did not match before or changes a setting in `auth`.

- `credential_host_not_allowed` (HTTP status 400)

  The request includes a host that no credential may reach.

- `credential_host_restricted` (HTTP status 400)

  The organization has a network rule that blocks, or requires approval for, requests to a host named in the request.

- `credential_limit_exceeded` (HTTP status 400)

  The Bundle already holds the maximum number of credentials. Only a create request returns this error.

- `credential_read_only` (HTTP status 400)

  The credential is read-only and can be changed only in claude.ai.

- `api_key_scope_missing` (HTTP status 403)

  The API key lacks the scope the request needs: `read:claude_tag` for a read, `write:claude_tag` for a change.

- `claude_tag_writes_not_enabled` (HTTP status 403)

  Changes through the Claude Tag API are not enabled for the organization.

- `compliance_configuration_restricted` (HTTP status 403)

  The organization's compliance configuration does not let Claude Tag store anything new.

- `organization_level_scoped_api_key_required` (HTTP status 403)

  The request was not authenticated with a scoped API key that is bound at the organization level.

- `remote_sessions_not_enabled` (HTTP status 403)

  Remote sessions are not enabled for the organization.

- `credential_already_exists` (HTTP status 409)

  Another credential of the Bundle has the same `allowed_hosts` and `path_prefixes`.

- `credential_host_in_use` (HTTP status 409)

  `allowed_hosts` covers a host that a read-only credential of the Bundle also covers.

- `slack_channel_set_up_settings_conflict` (HTTP status 409)

  The request set up the channel, but something else then changed or removed it. Nothing in `settings` was stored.

#### Example

```bash
curl https://api.anthropic.com/v1/organizations/claude_tag/bundles/$BUNDLE_ID/credentials/$CREDENTIAL_ID \
    -H 'Content-Type: application/json' \
    -H 'anthropic-version: 2026-10-21' \
    -H 'anthropic-beta: experimental-claude-tag-2026-10-21' \
    -H "Authorization: Bearer $ANTHROPIC_API_KEY" \
    -d '{
          "display_name": "Internal billing API"
        }'
```

##### Response (200)

```json
{
  "id": "apc_01SvpyRQK3nN6eH9uhRA7n1q",
  "allowed_hosts": [
    "api.example.com"
  ],
  "auth": {
    "headers": [
      {
        "name": "Authorization"
      }
    ],
    "type": "bearer"
  },
  "bundle_id": "capp_011CZkZjLP1cWxj5EtMmdgbq",
  "created_at": "2026-12-09T18:00:00Z",
  "display_name": "Internal billing API",
  "last_used_at": null,
  "path_prefixes": [
    "/api/v1/"
  ],
  "read_only": false,
  "type": "bundle_credential",
  "updated_at": "2026-12-09T18:00:00Z"
}
```
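
For an `oauth2_jwt_bearer` credential, a new `private_key` sent alone keeps the current `token_endpoint`, so that URL should be checked first. One way to sketch the rotation, assuming the PEM file has Unix line endings and `token_endpoint` appears once in the response; `rotate_private_key` is a hypothetical helper.

```bash
# Hypothetical helper. Arguments: bundle ID, credential ID, expected endpoint, PEM file.
rotate_private_key() {
  url="https://api.anthropic.com/v1/organizations/claude_tag/bundles/$1/credentials/$2"

  # Read the endpoint that the new key would be used with.
  current=$(curl -fsS "$url" \
      -H 'anthropic-version: 2026-10-21' \
      -H 'anthropic-beta: experimental-claude-tag-2026-10-21' \
      -H "Authorization: Bearer $ANTHROPIC_API_KEY" |
    sed -n 's/.*"token_endpoint"[[:space:]]*:[[:space:]]*"\([^"]*\)".*/\1/p')

  if [ "$current" != "$3" ]; then
    echo "token_endpoint is '$current', expected '$3'; key not sent" >&2
    return 1
  fi

  # Assumption: newlines are the only characters in the PEM that need JSON escaping.
  key=$(awk '{ printf "%s\\n", $0 }' "$4")

  printf '{"auth":{"type":"oauth2_jwt_bearer","private_key":"%s"}}' "$key" |
    curl -fsS "$url" \
      -H 'Content-Type: application/json' \
      -H 'anthropic-version: 2026-10-21' \
      -H 'anthropic-beta: experimental-claude-tag-2026-10-21' \
      -H "Authorization: Bearer $ANTHROPIC_API_KEY" \
      -d @-
}
```

If the read fails or the endpoint differs, the key is never sent.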

### Delete Bundle Credential

**DELETE** `/v1/organizations/claude_tag/bundles/{bundle_id}/credentials/{credential_id}`

Delete a credential and the host access that it granted. Claude Tag stops sending it within about a minute. Deleting does not revoke the secret at the outside service. You cannot undo a deletion.
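
A script might read the credential first and delete it only when `read_only` is false. A minimal sketch, assuming `read_only` appears once in the response; `delete_credential` is a hypothetical helper.

```bash
# Hypothetical helper. Arguments: bundle ID, credential ID.
delete_credential() {
  url="https://api.anthropic.com/v1/organizations/claude_tag/bundles/$1/credentials/$2"

  credential=$(curl -fsS "$url" \
      -H 'anthropic-version: 2026-10-21' \
      -H 'anthropic-beta: experimental-claude-tag-2026-10-21' \
      -H "Authorization: Bearer $ANTHROPIC_API_KEY") || return 1

  # Proceed only when the response explicitly says read_only is false.
  if ! printf '%s\n' "$credential" | grep -q '"read_only"[[:space:]]*:[[:space:]]*false'; then
    echo "$2 is read-only; change it in claude.ai" >&2
    return 1
  fi

  curl -fsS "$url" \
      -X DELETE \
      -H 'anthropic-version: 2026-10-21' \
      -H 'anthropic-beta: experimental-claude-tag-2026-10-21' \
      -H "Authorization: Bearer $ANTHROPIC_API_KEY"
}
```

If the secret must stop working, revoke it separately at the service that issued it.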

#### Path parameters

- `bundle_id: string`

  The Bundle's identifier, starting with `capp_`.

- `credential_id: string`

  The credential's identifier, starting with `apc_`.

#### Headers

- `"anthropic-version": optional string`

  The version of the Claude API you want to use.

  Read more about versioning and our version history [here](https://platform.claude.com/docs/en/api/versioning?sdk=http).

- `"anthropic-beta": optional array of AnthropicBeta`

  This endpoint is in beta: requests must send `experimental-claude-tag-2026-10-21` in this header.

  - `string`

  - `"computer-use-2024-10-22"`

  - `"computer-use-2025-01-24"`

  - `"output-128k-2025-02-19"`

  - `"mcp-client-2025-04-04"`

  - `"mcp-client-2025-11-20"`

  - `"dev-full-thinking-2025-05-14"`

  - `"interleaved-thinking-2025-05-14"`

  - `"code-execution-2025-05-22"`

  - `"context-1m-2025-08-07"`

  - `"context-management-2025-06-27"`

  - `"model-context-window-exceeded-2025-08-26"`

  - `"fast-mode-2026-02-01"`

  - `"output-300k-2026-03-24"`

  - `"user-profiles-2026-03-24"`

  - `"user-profiles-2026-08-18"`

  - `"user-profiles-2026-09-04"`

  - `"advisor-tool-2026-03-01"`

  - `"managed-agents-2026-04-01"`

  - `"dreaming-2026-04-21"`

  - `"thinking-token-count-2026-05-13"`

  - `"server-side-fallback-2026-06-01"`

  - `"server-side-fallback-2026-07-01"`

  - `"fallback-credit-2026-06-01"`

  - `"fallback-credit-2026-07-01"`

  - `"agent-memory-2026-07-22"`

  - `"mid-conversation-tool-changes-2026-07-01"`

  - `"compact-2026-01-12"`

  - `"computer-use-2025-11-24"`

  - `"mcp-tunnels-2026-06-22"`

  - `"structured-outputs-2025-11-13"`

  - `"task-budgets-2026-03-13"`

  - `"thinking-display-updates-2026-08-18"`

  - `"mid-conversation-output-config-2026-07-01"`

  - `"thinking-binding-controls-2026-08-01"`

  - `"mid-conversation-system-clear-at-2026-08-21"`

  - `"compact-2026-09-04"`

  - `"inline-tools-2026-09-15"`

  - `"mcp-client-2026-09-15"`

  - `"ce-plugins-2026-09-01"`

  - `"spend-limit-reads-2026-09-26"`

  - `"telemetry-destinations-2026-08-11"`

  - `"webhooks-2026-10-07"`

  - `"admin-user-sign-out-2026-10-08"`

  - `"message-threads-2026-08-12"`

  - `"analytics-usage-cost-2026-08-24"`

  - `"experimental-claude-tag-2026-10-21"`

  - `"admin-ip-allowlist-2026-10-22"`

  - `"ce-claude-code-managed-settings-2026-10-06"`

  - `"ce-connectors-2026-09-16"`

  - `"ce-project-tags-2026-10-09"`

  - `"efs-2026-10-01"`

  - `"google-managed-data-controls-2026-09-01"`

  - `"mcp-client-2026-11-21"`

  - `"platform-efs-attestation-2026-11-05"`

  - `"resumption-2026-10-08"`

  - `"thinking-display-titles-2026-12-01"`

  - `"user-profiles-billing-2026-10-01"`

#### Returns

- `BetaClaudeTagDeletedBundleCredential object`

  Confirms that a credential was deleted.

  - `type: "bundle_credential_deleted"`

  - `bundle_credential_id: string`

    The identifier the credential had.

#### Errors

Any method can also return the general [HTTP errors](https://platform.claude.com/docs/en/api/errors?sdk=http).

Each code below is the value of `error.details.error_code` in the response body.

- `bundle_attachment_not_supported` (HTTP status 400)

  The Bundle has an attachment this API does not support editing, so the Bundle can be changed only in claude.ai.

- `bundle_on_call` (HTTP status 400)

  The Bundle is managed in claude.ai and cannot be changed through the API.

- `credential_read_only` (HTTP status 400)

  The credential is read-only and can be changed only in claude.ai.

- `api_key_scope_missing` (HTTP status 403)

  The API key lacks the scope the request needs: `read:claude_tag` for a read, `write:claude_tag` for a change.

- `claude_tag_credentials_not_enabled` (HTTP status 403)

  Bundle Credentials are not enabled for the organization. An organization owner can delete the credential in claude.ai.

- `claude_tag_writes_not_enabled` (HTTP status 403)

  Changes through the Claude Tag API are not enabled for the organization.

- `compliance_configuration_restricted` (HTTP status 403)

  The organization's compliance configuration does not let Claude Tag store anything new.

- `organization_level_scoped_api_key_required` (HTTP status 403)

  The request was not authenticated with a scoped API key that is bound at the organization level.

- `slack_channel_set_up_settings_conflict` (HTTP status 409)

  The request set up the channel, but something else then changed or removed it. Nothing in `settings` was stored.

#### Example

```bash
curl https://api.anthropic.com/v1/organizations/claude_tag/bundles/$BUNDLE_ID/credentials/$CREDENTIAL_ID \
    -X DELETE \
    -H 'anthropic-version: 2026-10-21' \
    -H 'anthropic-beta: experimental-claude-tag-2026-10-21' \
    -H "Authorization: Bearer $ANTHROPIC_API_KEY"
```

##### Response (200)

```json
{
  "bundle_credential_id": "bundle_credential_id",
  "type": "bundle_credential_deleted"
}
```

## Organization › Claude Tag › Bundles › Domains

### List Bundle Domains

**GET** `/v1/organizations/claude_tag/bundles/{bundle_id}/domains`

List the hosts that a Bundle allows or blocks, newest first by `created_at`.

#### Path parameters

- `bundle_id: string`

  The Bundle's identifier, starting with `capp_`.

#### Query parameters

- `limit: optional number`

  Number of items to return per page, between 1 and 100. Defaults to 20.

  format: int32, maximum: 100

- `page: optional string`

  Opaque cursor from a previous response's `next_page`.
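
The two parameters combine into a paging loop: pass each response's `next_page` as the next request's `page`. A minimal sketch; `next_page` is null on the last page, and `list_domains` is a hypothetical helper.

```bash
# Hypothetical helper: print every page of a Bundle's domains. Argument: bundle ID.
list_domains() {
  url="https://api.anthropic.com/v1/organizations/claude_tag/bundles/$1/domains"
  page=""
  while :; do
    # -G sends the URL-encoded data as a query string; page is added only when set.
    body=$(curl -fsS -G "$url" \
        --data-urlencode 'limit=100' \
        ${page:+--data-urlencode "page=$page"} \
        -H 'anthropic-version: 2026-10-21' \
        -H 'anthropic-beta: experimental-claude-tag-2026-10-21' \
        -H "Authorization: Bearer $ANTHROPIC_API_KEY") || return 1
    printf '%s\n' "$body"

    # next_page is null on the last page, so nothing matches.
    page=$(printf '%s\n' "$body" |
      sed -n 's/.*"next_page"[[:space:]]*:[[:space:]]*"\([^"]*\)".*/\1/p')
    [ -n "$page" ] || break
  done
}
```

The cursor is opaque, so the sketch passes it back unchanged apart from URL encoding.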

#### Headers

- `"anthropic-version": optional string`

  The version of the Claude API you want to use.

  Read more about versioning and our version history [here](https://platform.claude.com/docs/en/api/versioning?sdk=http).

- `"anthropic-beta": optional array of AnthropicBeta`

  This endpoint is in beta: requests must send `experimental-claude-tag-2026-10-21` in this header.

  - `string`

  - `"computer-use-2024-10-22"`

  - `"computer-use-2025-01-24"`

  - `"output-128k-2025-02-19"`

  - `"mcp-client-2025-04-04"`

  - `"mcp-client-2025-11-20"`

  - `"dev-full-thinking-2025-05-14"`

  - `"interleaved-thinking-2025-05-14"`

  - `"code-execution-2025-05-22"`

  - `"context-1m-2025-08-07"`

  - `"context-management-2025-06-27"`

  - `"model-context-window-exceeded-2025-08-26"`

  - `"fast-mode-2026-02-01"`

  - `"output-300k-2026-03-24"`

  - `"user-profiles-2026-03-24"`

  - `"user-profiles-2026-08-18"`

  - `"user-profiles-2026-09-04"`

  - `"advisor-tool-2026-03-01"`

  - `"managed-agents-2026-04-01"`

  - `"dreaming-2026-04-21"`

  - `"thinking-token-count-2026-05-13"`

  - `"server-side-fallback-2026-06-01"`

  - `"server-side-fallback-2026-07-01"`

  - `"fallback-credit-2026-06-01"`

  - `"fallback-credit-2026-07-01"`

  - `"agent-memory-2026-07-22"`

  - `"mid-conversation-tool-changes-2026-07-01"`

  - `"compact-2026-01-12"`

  - `"computer-use-2025-11-24"`

  - `"mcp-tunnels-2026-06-22"`

  - `"structured-outputs-2025-11-13"`

  - `"task-budgets-2026-03-13"`

  - `"thinking-display-updates-2026-08-18"`

  - `"mid-conversation-output-config-2026-07-01"`

  - `"thinking-binding-controls-2026-08-01"`

  - `"mid-conversation-system-clear-at-2026-08-21"`

  - `"compact-2026-09-04"`

  - `"inline-tools-2026-09-15"`

  - `"mcp-client-2026-09-15"`

  - `"ce-plugins-2026-09-01"`

  - `"spend-limit-reads-2026-09-26"`

  - `"telemetry-destinations-2026-08-11"`

  - `"webhooks-2026-10-07"`

  - `"admin-user-sign-out-2026-10-08"`

  - `"message-threads-2026-08-12"`

  - `"analytics-usage-cost-2026-08-24"`

  - `"experimental-claude-tag-2026-10-21"`

  - `"admin-ip-allowlist-2026-10-22"`

  - `"ce-claude-code-managed-settings-2026-10-06"`

  - `"ce-connectors-2026-09-16"`

  - `"ce-project-tags-2026-10-09"`

  - `"efs-2026-10-01"`

  - `"google-managed-data-controls-2026-09-01"`

  - `"mcp-client-2026-11-21"`

  - `"platform-efs-attestation-2026-11-05"`

  - `"resumption-2026-10-08"`

  - `"thinking-display-titles-2026-12-01"`

  - `"user-profiles-billing-2026-10-01"`

#### Returns

- `data: array of BetaClaudeTagBundleDomain`

  Bundle Domains on this page, newest first.

  - `type: "bundle_domain"`

  - `id: string`

    The Bundle Domain's identifier. Starts with `apr_`.

  - `action: BetaClaudeTagBundleDomainAction`

    What happens to the requests that `match` covers.

    - `BetaClaudeTagBundleDomainAllow object`

      Let the requests through.

      - `type: "allow"`

    - `BetaClaudeTagBundleDomainBlock object`

      Refuse the requests.

      - `type: "block"`

  - `bundle_id: string`

    The Bundle's identifier. Starts with `capp_`.

  - `created_at: string`

    Time the Bundle Domain was created.

    format: date-time

  - `match: BetaClaudeTagBundleDomainMatch`

    The requests the Bundle Domain covers.

    - `condition: string or null`

      A CEL expression that the requests must also satisfy. Null when there is none. This API cannot set it.

    - `hosts: array of string`

      The hosts covered. An entry is a hostname, or `*.` followed by a domain, which covers the hosts under that domain but not the domain itself. `["*"]` covers every host. Never empty.

    - `methods: array of BetaClaudeTagBundleDomainMethod or null`

      The HTTP methods covered. Null covers every method.

      - `"GET"`

      - `"HEAD"`

      - `"POST"`

      - `"PUT"`

      - `"PATCH"`

      - `"DELETE"`

      - `"OPTIONS"`

    - `path_patterns: array of string or null`

      RE2 regular expressions for the paths covered. Null covers every path.

    - `ports: array of number or null`

      The ports covered. Null covers every port.

  - `read_only: boolean`

    True when this API cannot update or delete the Bundle Domain.

  - `updated_at: string`

    Time of the last change to the Bundle Domain.

    format: date-time

- `next_page: string or null`

  Cursor for the next page. Null on the last page.
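
The three forms of a `hosts` entry can be sketched locally as below. `host_covered` is a hypothetical helper, not part of the API, and it only approximates the matching described above.

```bash
# Hypothetical helper: succeeds when the `hosts` entry $2 covers hostname $1.
host_covered() {
  case "$2" in
    '*')
      # A lone "*" covers every host.
      return 0 ;;
    '*.'*)
      # Drop the leading "*", leaving a suffix such as ".example.com".
      suffix="${2#?}"
      # Covers the hosts under that domain and not the domain itself.
      case "$1" in
        ?*"$suffix") return 0 ;;
        *) return 1 ;;
      esac ;;
    *)
      # Anything else is treated as an exact hostname.
      [ "$1" = "$2" ] ;;
  esac
}

host_covered api.example.com '*.example.com' && echo "covered"      # prints "covered"
host_covered example.com '*.example.com' || echo "not covered"      # prints "not covered"
```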

#### Errors

Any method can also return the general [HTTP errors](https://platform.claude.com/docs/en/api/errors?sdk=http).

Each code below is the value of `error.details.error_code` in the response body.

- `api_key_scope_missing` (HTTP status 403)

  The API key lacks the scope the request needs: `read:claude_tag` for a read, `write:claude_tag` for a change.

- `claude_tag_writes_not_enabled` (HTTP status 403)

  Changes through the Claude Tag API are not enabled for the organization.

- `compliance_configuration_restricted` (HTTP status 403)

  The organization's compliance configuration does not let Claude Tag store anything new.

- `organization_level_scoped_api_key_required` (HTTP status 403)

  The credential is not a scoped API key that is bound at the organization level.

#### Example

```bash
curl https://api.anthropic.com/v1/organizations/claude_tag/bundles/$BUNDLE_ID/domains \
    -H 'anthropic-version: 2026-10-21' \
    -H 'anthropic-beta: experimental-claude-tag-2026-10-21' \
    -H "Authorization: Bearer $ANTHROPIC_API_KEY"
```

##### Response (200)

```json
{
  "data": [
    {
      "id": "apr_01SvpyRQK3nN6eH9uhRA7n1q",
      "action": {
        "type": "allow"
      },
      "bundle_id": "capp_011CZkZjLP1cWxj5EtMmdgbq",
      "created_at": "2026-12-01T17:00:00Z",
      "match": {
        "condition": null,
        "hosts": [
          "example.com"
        ],
        "methods": [
          "GET",
          "HEAD",
          "OPTIONS"
        ],
        "path_patterns": [
          "^/docs(/|$)"
        ],
        "ports": [
          443
        ]
      },
      "read_only": false,
      "type": "bundle_domain",
      "updated_at": "2026-12-01T17:00:00Z"
    }
  ],
  "next_page": "next_page"
}
```
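
A minimal sketch of reading every page by passing each response's `next_page` back as `page` until it is null. `list_all_domains` is a hypothetical name, and the `sed` extraction assumes the cursor contains no escaped double quotes.

```bash
# Hypothetical helper: prints the raw JSON body of every page in turn.
list_all_domains() {
  page=""
  while :; do
    # -G sends the --data-urlencode values as query parameters.
    # The page parameter is added only once a cursor is known.
    body=$(curl -sS --fail -G \
      "https://api.anthropic.com/v1/organizations/claude_tag/bundles/$BUNDLE_ID/domains" \
      --data-urlencode "limit=100" \
      ${page:+--data-urlencode "page=$page"} \
      -H 'anthropic-version: 2026-10-21' \
      -H 'anthropic-beta: experimental-claude-tag-2026-10-21' \
      -H "Authorization: Bearer $ANTHROPIC_API_KEY") || return 1
    printf '%s\n' "$body"

    # Assumption: the cursor has no escaped quotes. A null value yields "".
    page=$(printf '%s\n' "$body" | sed -n 's/.*"next_page": *"\([^"]*\)".*/\1/p')
    [ -n "$page" ] || break
  done
}
```

The cursor is opaque, so the sketch URL-encodes it and sends it back unchanged. A JSON parser would be sturdier than `sed` in production code.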

### Create Bundle Domain

**POST** `/v1/organizations/claude_tag/bundles/{bundle_id}/domains`

Allow or block requests in the sessions that can use a Bundle. In an Anthropic-hosted environment, the rule does not apply to Claude's fetch tool, or to API requests and Git operations on GitHub. A Bundle attached closer to the channel can override a block.

By default, allowing a named host covers only `GET`, `HEAD`, and `OPTIONS`, and it stops other methods that only the environment allowed.

You can retry the request after a timeout or a 5xx response: the retry returns 409 if the earlier attempt stored the Bundle Domain.

#### Path parameters

- `bundle_id: string`

  The Bundle's identifier, starting with `capp_`.

#### Headers

- `"anthropic-version": optional string`

  The version of the Claude API you want to use.

  Read more about versioning and our version history [here](https://platform.claude.com/docs/en/api/versioning?sdk=http).

- `"anthropic-beta": optional array of AnthropicBeta`

  This endpoint is in beta: requests must send `experimental-claude-tag-2026-10-21` in this header.

  - `string`

  - `"computer-use-2024-10-22"`

  - `"computer-use-2025-01-24"`

  - `"output-128k-2025-02-19"`

  - `"mcp-client-2025-04-04"`

  - `"mcp-client-2025-11-20"`

  - `"dev-full-thinking-2025-05-14"`

  - `"interleaved-thinking-2025-05-14"`

  - `"code-execution-2025-05-22"`

  - `"context-1m-2025-08-07"`

  - `"context-management-2025-06-27"`

  - `"model-context-window-exceeded-2025-08-26"`

  - `"fast-mode-2026-02-01"`

  - `"output-300k-2026-03-24"`

  - `"user-profiles-2026-03-24"`

  - `"user-profiles-2026-08-18"`

  - `"user-profiles-2026-09-04"`

  - `"advisor-tool-2026-03-01"`

  - `"managed-agents-2026-04-01"`

  - `"dreaming-2026-04-21"`

  - `"thinking-token-count-2026-05-13"`

  - `"server-side-fallback-2026-06-01"`

  - `"server-side-fallback-2026-07-01"`

  - `"fallback-credit-2026-06-01"`

  - `"fallback-credit-2026-07-01"`

  - `"agent-memory-2026-07-22"`

  - `"mid-conversation-tool-changes-2026-07-01"`

  - `"compact-2026-01-12"`

  - `"computer-use-2025-11-24"`

  - `"mcp-tunnels-2026-06-22"`

  - `"structured-outputs-2025-11-13"`

  - `"task-budgets-2026-03-13"`

  - `"thinking-display-updates-2026-08-18"`

  - `"mid-conversation-output-config-2026-07-01"`

  - `"thinking-binding-controls-2026-08-01"`

  - `"mid-conversation-system-clear-at-2026-08-21"`

  - `"compact-2026-09-04"`

  - `"inline-tools-2026-09-15"`

  - `"mcp-client-2026-09-15"`

  - `"ce-plugins-2026-09-01"`

  - `"spend-limit-reads-2026-09-26"`

  - `"telemetry-destinations-2026-08-11"`

  - `"webhooks-2026-10-07"`

  - `"admin-user-sign-out-2026-10-08"`

  - `"message-threads-2026-08-12"`

  - `"analytics-usage-cost-2026-08-24"`

  - `"experimental-claude-tag-2026-10-21"`

  - `"admin-ip-allowlist-2026-10-22"`

  - `"ce-claude-code-managed-settings-2026-10-06"`

  - `"ce-connectors-2026-09-16"`

  - `"ce-project-tags-2026-10-09"`

  - `"efs-2026-10-01"`

  - `"google-managed-data-controls-2026-09-01"`

  - `"mcp-client-2026-11-21"`

  - `"platform-efs-attestation-2026-11-05"`

  - `"resumption-2026-10-08"`

  - `"thinking-display-titles-2026-12-01"`

  - `"user-profiles-billing-2026-10-01"`

#### Body parameters

- `action: BetaClaudeTagBundleDomainAction`

  What happens to the requests that `match` covers.

  - `BetaClaudeTagBundleDomainAllow object`

    Let the requests through.

    - `type: "allow"`

  - `BetaClaudeTagBundleDomainBlock object`

    Refuse the requests.

    - `type: "block"`

- `match: BetaClaudeTagBundleDomainMatchParam`

  The requests to cover.

  - `hosts: array of string`

    The hosts. An entry is a hostname, or `*.` followed by a domain. `*.example.com` does not cover `example.com` itself. To allow every host, send `["*"]`. You cannot use `*` in a block or with other hosts.

  - `methods: optional array of BetaClaudeTagBundleDomainMethod or null`

    The HTTP methods. Null covers every method, including `POST` and `DELETE`. Defaults to `GET`, `HEAD`, and `OPTIONS` for an allow and to every method for a block.

    - `"GET"`

    - `"HEAD"`

    - `"POST"`

    - `"PUT"`

    - `"PATCH"`

    - `"DELETE"`

    - `"OPTIONS"`

  - `path_patterns: optional array of string or null`

    RE2 regular expressions for the paths. A pattern can match anywhere in the path. Null, the default, covers every path.

  - `ports: optional array of number or null`

    The port numbers. Defaults to `[443]` for an allow and to null (every port) for a block. It cannot be null for an allow.
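
Because a pattern can match anywhere in the path, anchoring it changes what it covers. The sketch below uses `grep -E` as a stand-in for RE2, on the assumption that these simple patterns behave the same in both engines. `path_covered` is a hypothetical helper.

```bash
# Hypothetical helper: succeeds when pattern $2 matches somewhere in path $1.
# Assumption: POSIX extended regex approximates RE2 for these patterns.
path_covered() {
  printf '%s\n' "$1" | grep -Eq -e "$2"
}

path_covered /internal/docs '/docs' && echo "covered"             # unanchored: prints "covered"
path_covered /internal/docs '^/docs(/|$)' || echo "not covered"   # prints "not covered"
path_covered /docs-old '^/docs(/|$)' || echo "not covered"        # prints "not covered"
path_covered /docs/intro '^/docs(/|$)' && echo "covered"          # prints "covered"
```

The `^` ties the match to the start of the path, and `(/|$)` keeps it from spilling onto siblings such as `/docs-old`.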

#### Returns

- `BetaClaudeTagBundleDomain object`

  A network rule of a Bundle. It allows or blocks requests in the sessions that can use the Bundle.

  - `type: "bundle_domain"`

  - `id: string`

    The Bundle Domain's identifier. Starts with `apr_`.

  - `action: BetaClaudeTagBundleDomainAction`

    What happens to the requests that `match` covers.

    - `BetaClaudeTagBundleDomainAllow object`

      Let the requests through.

      - `type: "allow"`

    - `BetaClaudeTagBundleDomainBlock object`

      Refuse the requests.

      - `type: "block"`

  - `bundle_id: string`

    The Bundle's identifier. Starts with `capp_`.

  - `created_at: string`

    Time the Bundle Domain was created.

    format: date-time

  - `match: BetaClaudeTagBundleDomainMatch`

    The requests the Bundle Domain covers.

    - `condition: string or null`

      A CEL expression that the requests must also satisfy. Null when there is none. This API cannot set it.

    - `hosts: array of string`

      The hosts covered. An entry is a hostname, or `*.` followed by a domain, which covers the hosts under that domain but not the domain itself. `["*"]` covers every host. Never empty.

    - `methods: array of BetaClaudeTagBundleDomainMethod or null`

      The HTTP methods covered. Null covers every method.

      - `"GET"`

      - `"HEAD"`

      - `"POST"`

      - `"PUT"`

      - `"PATCH"`

      - `"DELETE"`

      - `"OPTIONS"`

    - `path_patterns: array of string or null`

      RE2 regular expressions for the paths covered. Null covers every path.

    - `ports: array of number or null`

      The ports covered. Null covers every port.

  - `read_only: boolean`

    True when this API cannot update or delete the Bundle Domain.

  - `updated_at: string`

    Time of the last change to the Bundle Domain.

    format: date-time

#### Errors

Any method can also return the general [HTTP errors](https://platform.claude.com/docs/en/api/errors?sdk=http).

Each code below is the value of `error.details.error_code` in the response body.

- `bundle_attachment_not_supported` (HTTP status 400)

  The Bundle has an attachment this API does not support editing, so the Bundle can be changed only in claude.ai.

- `bundle_on_call` (HTTP status 400)

  This Bundle is managed in claude.ai and can't be changed through the API.

- `cmek_not_ruled_out` (HTTP status 400)

  The request is not supported for an organization that may use customer-managed encryption keys.

- `cmek_operation_unsupported` (HTTP status 400)

  The request is not supported for an organization that uses customer-managed encryption keys.

- `credential_host_restricted` (HTTP status 400)

  The organization has a network rule that blocks, or requires approval for, requests to a host named in this request.

- `domain_limit_exceeded` (HTTP status 400)

  The Bundle already holds the maximum number of Bundle Domains. Only a create request returns this code.

- `api_key_scope_missing` (HTTP status 403)

  The API key lacks the scope the request needs: `read:claude_tag` for a read, `write:claude_tag` for a change.

- `claude_tag_writes_not_enabled` (HTTP status 403)

  Changes through the Claude Tag API are not enabled for the organization.

- `compliance_configuration_restricted` (HTTP status 403)

  The organization's compliance configuration does not let Claude Tag store anything new.

- `organization_level_scoped_api_key_required` (HTTP status 403)

  The credential is not a scoped API key that is bound at the organization level.

- `remote_sessions_not_enabled` (HTTP status 403)

  Remote sessions are not enabled for the organization.

- `domain_already_exists` (HTTP status 409)

  Another Bundle Domain in this Bundle has the same `match` and `action`.
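
A minimal sketch of retrying a create after a timeout or a 5xx and treating 409 as "the rule is already stored". The `create_domain` name, the three-attempt limit, the 30-second timeout, and the linear backoff are all assumptions made for illustration.

```bash
# Hypothetical helper: $1 is the JSON request body.
create_domain() {
  attempt=1
  while [ "$attempt" -le 3 ]; do   # Assumption: three attempts.
    # curl reports 000 as the status when no HTTP response arrived.
    status=$(curl -s -o /dev/null -w '%{http_code}' --max-time 30 \
      "https://api.anthropic.com/v1/organizations/claude_tag/bundles/$BUNDLE_ID/domains" \
      -H 'Content-Type: application/json' \
      -H 'anthropic-version: 2026-10-21' \
      -H 'anthropic-beta: experimental-claude-tag-2026-10-21' \
      -H "Authorization: Bearer $ANTHROPIC_API_KEY" \
      -d "$1") || true
    case "$status" in
      200) echo "created"; return 0 ;;
      409) echo "already stored"; return 0 ;;
      000|5??) sleep "$attempt" ;;   # Assumption: linear backoff before retrying.
      *) echo "failed: HTTP $status" >&2; return 1 ;;
    esac
    attempt=$((attempt + 1))
  done
  return 1
}
```

A 409 on the first attempt means a Bundle Domain with the same `match` and `action` existed before the call, which some callers may want to report separately.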

#### Example

```bash
curl https://api.anthropic.com/v1/organizations/claude_tag/bundles/$BUNDLE_ID/domains \
    -H 'Content-Type: application/json' \
    -H 'anthropic-version: 2026-10-21' \
    -H 'anthropic-beta: experimental-claude-tag-2026-10-21' \
    -H "Authorization: Bearer $ANTHROPIC_API_KEY" \
    -d '{
          "action": {
            "type": "allow"
          },
          "match": {
            "hosts": [
              "example.com"
            ]
          }
        }'
```

##### Response (200)

```json
{
  "id": "apr_01SvpyRQK3nN6eH9uhRA7n1q",
  "action": {
    "type": "allow"
  },
  "bundle_id": "capp_011CZkZjLP1cWxj5EtMmdgbq",
  "created_at": "2026-12-01T17:00:00Z",
  "match": {
    "condition": null,
    "hosts": [
      "example.com"
    ],
    "methods": [
      "GET",
      "HEAD",
      "OPTIONS"
    ],
    "path_patterns": [
      "^/docs(/|$)"
    ],
    "ports": [
      443
    ]
  },
  "read_only": false,
  "type": "bundle_domain",
  "updated_at": "2026-12-01T17:00:00Z"
}
```
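
A sketch of a block rule that refuses write methods on a domain and its subdomains. The `create_block_rule` name and the choice of hosts and methods are assumptions for illustration.

```bash
# Hypothetical helper: blocks write methods on example.com and its subdomains.
create_block_rule() {
  # Both host entries are listed because *.example.com does not cover example.com.
  # ports and path_patterns are omitted, so a block covers every port and path.
  curl "https://api.anthropic.com/v1/organizations/claude_tag/bundles/$BUNDLE_ID/domains" \
    -H 'Content-Type: application/json' \
    -H 'anthropic-version: 2026-10-21' \
    -H 'anthropic-beta: experimental-claude-tag-2026-10-21' \
    -H "Authorization: Bearer $ANTHROPIC_API_KEY" \
    -d '{
          "action": { "type": "block" },
          "match": {
            "hosts": ["example.com", "*.example.com"],
            "methods": ["POST", "PUT", "PATCH", "DELETE"]
          }
        }'
}
```

Leaving out `methods` as well would block every method on those hosts.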

### Get Bundle Domain

**GET** `/v1/organizations/claude_tag/bundles/{bundle_id}/domains/{domain_id}`

Get one Bundle Domain.

#### Path parameters

- `bundle_id: string`

  The Bundle's identifier, starting with `capp_`.

- `domain_id: string`

  The Bundle Domain's identifier, starting with `apr_`.

#### Headers

- `"anthropic-version": optional string`

  The version of the Claude API you want to use.

  Read more about versioning and our version history [here](https://platform.claude.com/docs/en/api/versioning?sdk=http).

- `"anthropic-beta": optional array of AnthropicBeta`

  This endpoint is in beta: requests must send `experimental-claude-tag-2026-10-21` in this header.

  - `string`

  - `"computer-use-2024-10-22"`

  - `"computer-use-2025-01-24"`

  - `"output-128k-2025-02-19"`

  - `"mcp-client-2025-04-04"`

  - `"mcp-client-2025-11-20"`

  - `"dev-full-thinking-2025-05-14"`

  - `"interleaved-thinking-2025-05-14"`

  - `"code-execution-2025-05-22"`

  - `"context-1m-2025-08-07"`

  - `"context-management-2025-06-27"`

  - `"model-context-window-exceeded-2025-08-26"`

  - `"fast-mode-2026-02-01"`

  - `"output-300k-2026-03-24"`

  - `"user-profiles-2026-03-24"`

  - `"user-profiles-2026-08-18"`

  - `"user-profiles-2026-09-04"`

  - `"advisor-tool-2026-03-01"`

  - `"managed-agents-2026-04-01"`

  - `"dreaming-2026-04-21"`

  - `"thinking-token-count-2026-05-13"`

  - `"server-side-fallback-2026-06-01"`

  - `"server-side-fallback-2026-07-01"`

  - `"fallback-credit-2026-06-01"`

  - `"fallback-credit-2026-07-01"`

  - `"agent-memory-2026-07-22"`

  - `"mid-conversation-tool-changes-2026-07-01"`

  - `"compact-2026-01-12"`

  - `"computer-use-2025-11-24"`

  - `"mcp-tunnels-2026-06-22"`

  - `"structured-outputs-2025-11-13"`

  - `"task-budgets-2026-03-13"`

  - `"thinking-display-updates-2026-08-18"`

  - `"mid-conversation-output-config-2026-07-01"`

  - `"thinking-binding-controls-2026-08-01"`

  - `"mid-conversation-system-clear-at-2026-08-21"`

  - `"compact-2026-09-04"`

  - `"inline-tools-2026-09-15"`

  - `"mcp-client-2026-09-15"`

  - `"ce-plugins-2026-09-01"`

  - `"spend-limit-reads-2026-09-26"`

  - `"telemetry-destinations-2026-08-11"`

  - `"webhooks-2026-10-07"`

  - `"admin-user-sign-out-2026-10-08"`

  - `"message-threads-2026-08-12"`

  - `"analytics-usage-cost-2026-08-24"`

  - `"experimental-claude-tag-2026-10-21"`

  - `"admin-ip-allowlist-2026-10-22"`

  - `"ce-claude-code-managed-settings-2026-10-06"`

  - `"ce-connectors-2026-09-16"`

  - `"ce-project-tags-2026-10-09"`

  - `"efs-2026-10-01"`

  - `"google-managed-data-controls-2026-09-01"`

  - `"mcp-client-2026-11-21"`

  - `"platform-efs-attestation-2026-11-05"`

  - `"resumption-2026-10-08"`

  - `"thinking-display-titles-2026-12-01"`

  - `"user-profiles-billing-2026-10-01"`

#### Returns

- `BetaClaudeTagBundleDomain object`

  A network rule of a Bundle. It allows or blocks requests in the sessions that can use the Bundle.

  - `type: "bundle_domain"`

  - `id: string`

    The Bundle Domain's identifier. Starts with `apr_`.

  - `action: BetaClaudeTagBundleDomainAction`

    What happens to the requests that `match` covers.

    - `BetaClaudeTagBundleDomainAllow object`

      Let the requests through.

      - `type: "allow"`

    - `BetaClaudeTagBundleDomainBlock object`

      Refuse the requests.

      - `type: "block"`

  - `bundle_id: string`

    The Bundle's identifier. Starts with `capp_`.

  - `created_at: string`

    Time the Bundle Domain was created.

    format: date-time

  - `match: BetaClaudeTagBundleDomainMatch`

    The requests the Bundle Domain covers.

    - `condition: string or null`

      A CEL expression that the requests must also satisfy. Null when there is none. This API cannot set it.

    - `hosts: array of string`

      The hosts covered. An entry is a hostname, or `*.` followed by a domain, which covers the hosts under that domain but not the domain itself. `["*"]` covers every host. Never empty.

    - `methods: array of BetaClaudeTagBundleDomainMethod or null`

      The HTTP methods covered. Null covers every method.

      - `"GET"`

      - `"HEAD"`

      - `"POST"`

      - `"PUT"`

      - `"PATCH"`

      - `"DELETE"`

      - `"OPTIONS"`

    - `path_patterns: array of string or null`

      RE2 regular expressions for the paths covered. Null covers every path.

    - `ports: array of number or null`

      The ports covered. Null covers every port.

  - `read_only: boolean`

    True when this API cannot update or delete the Bundle Domain.

  - `updated_at: string`

    Time of the last change to the Bundle Domain.

    format: date-time

#### Errors

Any method can also return the general [HTTP errors](https://platform.claude.com/docs/en/api/errors?sdk=http).

Each code below is the value of `error.details.error_code` in the response body.

- `api_key_scope_missing` (HTTP status 403)

  The API key lacks the scope the request needs: `read:claude_tag` for a read, `write:claude_tag` for a change.

- `claude_tag_writes_not_enabled` (HTTP status 403)

  Changes through the Claude Tag API are not enabled for the organization.

- `compliance_configuration_restricted` (HTTP status 403)

  The organization's compliance configuration does not let Claude Tag store anything new.

- `organization_level_scoped_api_key_required` (HTTP status 403)

  The credential is not a scoped API key that is bound at the organization level.

#### Example

```bash
curl https://api.anthropic.com/v1/organizations/claude_tag/bundles/$BUNDLE_ID/domains/$DOMAIN_ID \
    -H 'anthropic-version: 2026-10-21' \
    -H 'anthropic-beta: experimental-claude-tag-2026-10-21' \
    -H "Authorization: Bearer $ANTHROPIC_API_KEY"
```

##### Response (200)

```json
{
  "id": "apr_01SvpyRQK3nN6eH9uhRA7n1q",
  "action": {
    "type": "allow"
  },
  "bundle_id": "capp_011CZkZjLP1cWxj5EtMmdgbq",
  "created_at": "2026-12-01T17:00:00Z",
  "match": {
    "condition": null,
    "hosts": [
      "example.com"
    ],
    "methods": [
      "GET",
      "HEAD",
      "OPTIONS"
    ],
    "path_patterns": [
      "^/docs(/|$)"
    ],
    "ports": [
      443
    ]
  },
  "read_only": false,
  "type": "bundle_domain",
  "updated_at": "2026-12-01T17:00:00Z"
}
```
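
One possible use of this endpoint is to check `read_only` before attempting an update or delete. `domain_is_editable` is a hypothetical helper, and the `grep` check assumes the text `"read_only": false` appears only as that field.

```bash
# Hypothetical helper. Exit status: 0 editable, 1 read-only, 2 request failed.
domain_is_editable() {
  body=$(curl -sS --fail \
    "https://api.anthropic.com/v1/organizations/claude_tag/bundles/$BUNDLE_ID/domains/$DOMAIN_ID" \
    -H 'anthropic-version: 2026-10-21' \
    -H 'anthropic-beta: experimental-claude-tag-2026-10-21' \
    -H "Authorization: Bearer $ANTHROPIC_API_KEY") || return 2
  # Assumption: a text match is enough to read this boolean field.
  printf '%s\n' "$body" | grep -Eq '"read_only": *false'
}
```

A passing check does not guarantee that a later change succeeds, since Bundle-level and organization-level errors can still apply.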

### Update Bundle Domain

**POST** `/v1/organizations/claude_tag/bundles/{bundle_id}/domains/{domain_id}`

Change a Bundle Domain. Its identifier stays the same. Any field you leave out, including a field inside `match`, is unchanged. A request that changes `action` must also send `ports`, `methods`, and `path_patterns` in `match`.

#### Path parameters

- `bundle_id: string`

  The Bundle's identifier, starting with `capp_`.

- `domain_id: string`

  The Bundle Domain's identifier, starting with `apr_`.

#### Headers

- `"anthropic-version": optional string`

  The version of the Claude API you want to use.

  Read more about versioning and our version history [here](https://platform.claude.com/docs/en/api/versioning?sdk=http).

- `"anthropic-beta": optional array of AnthropicBeta`

  This endpoint is in beta: requests must send `experimental-claude-tag-2026-10-21` in this header.

  - `string`

  - `"computer-use-2024-10-22"`

  - `"computer-use-2025-01-24"`

  - `"output-128k-2025-02-19"`

  - `"mcp-client-2025-04-04"`

  - `"mcp-client-2025-11-20"`

  - `"dev-full-thinking-2025-05-14"`

  - `"interleaved-thinking-2025-05-14"`

  - `"code-execution-2025-05-22"`

  - `"context-1m-2025-08-07"`

  - `"context-management-2025-06-27"`

  - `"model-context-window-exceeded-2025-08-26"`

  - `"fast-mode-2026-02-01"`

  - `"output-300k-2026-03-24"`

  - `"user-profiles-2026-03-24"`

  - `"user-profiles-2026-08-18"`

  - `"user-profiles-2026-09-04"`

  - `"advisor-tool-2026-03-01"`

  - `"managed-agents-2026-04-01"`

  - `"dreaming-2026-04-21"`

  - `"thinking-token-count-2026-05-13"`

  - `"server-side-fallback-2026-06-01"`

  - `"server-side-fallback-2026-07-01"`

  - `"fallback-credit-2026-06-01"`

  - `"fallback-credit-2026-07-01"`

  - `"agent-memory-2026-07-22"`

  - `"mid-conversation-tool-changes-2026-07-01"`

  - `"compact-2026-01-12"`

  - `"computer-use-2025-11-24"`

  - `"mcp-tunnels-2026-06-22"`

  - `"structured-outputs-2025-11-13"`

  - `"task-budgets-2026-03-13"`

  - `"thinking-display-updates-2026-08-18"`

  - `"mid-conversation-output-config-2026-07-01"`

  - `"thinking-binding-controls-2026-08-01"`

  - `"mid-conversation-system-clear-at-2026-08-21"`

  - `"compact-2026-09-04"`

  - `"inline-tools-2026-09-15"`

  - `"mcp-client-2026-09-15"`

  - `"ce-plugins-2026-09-01"`

  - `"spend-limit-reads-2026-09-26"`

  - `"telemetry-destinations-2026-08-11"`

  - `"webhooks-2026-10-07"`

  - `"admin-user-sign-out-2026-10-08"`

  - `"message-threads-2026-08-12"`

  - `"analytics-usage-cost-2026-08-24"`

  - `"experimental-claude-tag-2026-10-21"`

  - `"admin-ip-allowlist-2026-10-22"`

  - `"ce-claude-code-managed-settings-2026-10-06"`

  - `"ce-connectors-2026-09-16"`

  - `"ce-project-tags-2026-10-09"`

  - `"efs-2026-10-01"`

  - `"google-managed-data-controls-2026-09-01"`

  - `"mcp-client-2026-11-21"`

  - `"platform-efs-attestation-2026-11-05"`

  - `"resumption-2026-10-08"`

  - `"thinking-display-titles-2026-12-01"`

  - `"user-profiles-billing-2026-10-01"`

#### Body parameters

- `action: optional BetaClaudeTagBundleDomainAction`

  What happens to the requests that `match` covers.

  - `BetaClaudeTagBundleDomainAllow object`

    Let the requests through.

    - `type: "allow"`

  - `BetaClaudeTagBundleDomainBlock object`

    Refuse the requests.

    - `type: "block"`

- `match: optional BetaClaudeTagBundleDomainMatchUpdate`

  The requests to cover.

  - `hosts: optional array of string`

    The hosts. The value replaces the whole list. An entry is a hostname, or `*.` followed by a domain. `*.example.com` does not cover `example.com` itself. To allow every host, send `["*"]`. You cannot use `*` in a block or with other hosts.

  - `methods: optional array of BetaClaudeTagBundleDomainMethod or null`

    The HTTP methods. The value replaces the whole list. Null covers every method, including `POST` and `DELETE`.

    - `"GET"`

    - `"HEAD"`

    - `"POST"`

    - `"PUT"`

    - `"PATCH"`

    - `"DELETE"`

    - `"OPTIONS"`

  - `path_patterns: optional array of string or null`

    RE2 regular expressions for the paths. The value replaces the whole list. A pattern can match anywhere in the path. Null covers every path.

  - `ports: optional array of number or null`

    The port numbers. The value replaces the whole list. Null covers every port. It cannot be null for an allow.
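
Since each list in `match` is sent whole, adding one method means resending the methods to keep. A sketch, assuming the rule currently covers `GET`, `HEAD`, and `OPTIONS`; `allow_post_too` is a hypothetical name.

```bash
# Hypothetical helper: adds POST to a rule.
# Assumption: the rule currently covers GET, HEAD, and OPTIONS.
allow_post_too() {
  # Sending only ["POST"] would drop the other three methods.
  # hosts, ports, and path_patterns are omitted, so they stay unchanged.
  curl "https://api.anthropic.com/v1/organizations/claude_tag/bundles/$BUNDLE_ID/domains/$DOMAIN_ID" \
    -H 'Content-Type: application/json' \
    -H 'anthropic-version: 2026-10-21' \
    -H 'anthropic-beta: experimental-claude-tag-2026-10-21' \
    -H "Authorization: Bearer $ANTHROPIC_API_KEY" \
    -d '{ "match": { "methods": ["GET", "HEAD", "OPTIONS", "POST"] } }'
}
```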

#### Returns

- `BetaClaudeTagBundleDomain object`

  A network rule of a Bundle. It allows or blocks requests in the sessions that can use the Bundle.

  - `type: "bundle_domain"`

  - `id: string`

    The Bundle Domain's identifier. Starts with `apr_`.

  - `action: BetaClaudeTagBundleDomainAction`

    What happens to the requests that `match` covers.

    - `BetaClaudeTagBundleDomainAllow object`

      Let the requests through.

      - `type: "allow"`

    - `BetaClaudeTagBundleDomainBlock object`

      Refuse the requests.

      - `type: "block"`

  - `bundle_id: string`

    The Bundle's identifier. Starts with `capp_`.

  - `created_at: string`

    Time the Bundle Domain was created.

    format: date-time

  - `match: BetaClaudeTagBundleDomainMatch`

    The requests the Bundle Domain covers.

    - `condition: string or null`

      A CEL expression that the requests must also satisfy. Null when there is none. This API cannot set it.

    - `hosts: array of string`

      The hosts covered. An entry is a hostname, or `*.` followed by a domain, which covers the hosts under that domain but not the domain itself. `["*"]` covers every host. Never empty.

    - `methods: array of BetaClaudeTagBundleDomainMethod or null`

      The HTTP methods covered. Null covers every method.

      - `"GET"`

      - `"HEAD"`

      - `"POST"`

      - `"PUT"`

      - `"PATCH"`

      - `"DELETE"`

      - `"OPTIONS"`

    - `path_patterns: array of string or null`

      RE2 regular expressions for the paths covered. Null covers every path.

    - `ports: array of number or null`

      The ports covered. Null covers every port.

  - `read_only: boolean`

    True when this API cannot update or delete the Bundle Domain.

  - `updated_at: string`

    Time of the last change to the Bundle Domain.

    format: date-time

#### Errors

Any method can also return the general [HTTP errors](https://platform.claude.com/docs/en/api/errors?sdk=http).

Each code below is the value of `error.details.error_code` in the response body.

- `bundle_attachment_not_supported` (HTTP status 400)

  The Bundle has an attachment this API does not support editing, so the Bundle can be changed only in claude.ai.

- `bundle_on_call` (HTTP status 400)

  This Bundle is managed in claude.ai and can't be changed through the API.

- `cmek_not_ruled_out` (HTTP status 400)

  The request is not supported for an organization that may use customer-managed encryption keys.

- `cmek_operation_unsupported` (HTTP status 400)

  The request is not supported for an organization that uses customer-managed encryption keys.

- `credential_host_restricted` (HTTP status 400)

  The organization has a network rule that blocks, or requires approval for, requests to a host named in this request.

- `domain_limit_exceeded` (HTTP status 400)

  The Bundle already holds the maximum number of Bundle Domains. Only a create request returns this code.

- `domain_read_only` (HTTP status 400)

  The Bundle Domain is read-only.

- `api_key_scope_missing` (HTTP status 403)

  The API key lacks the scope the request needs: `read:claude_tag` for a read, `write:claude_tag` for a change.

- `claude_tag_writes_not_enabled` (HTTP status 403)

  Changes through the Claude Tag API are not enabled for the organization.

- `compliance_configuration_restricted` (HTTP status 403)

  The organization's compliance configuration does not let Claude Tag store anything new.

- `organization_level_scoped_api_key_required` (HTTP status 403)

  The credential is not a scoped API key that is bound at the organization level.

- `remote_sessions_not_enabled` (HTTP status 403)

  Remote sessions are not enabled for the organization.

- `domain_already_exists` (HTTP status 409)

  Another Bundle Domain in this Bundle has the same `match` and `action`.

- `slack_channel_set_up_settings_conflict` (HTTP status 409)

  The request set up the channel, and something else then changed or removed it. No part of `settings` was stored.

#### Example

```bash
curl https://api.anthropic.com/v1/organizations/claude_tag/bundles/$BUNDLE_ID/domains/$DOMAIN_ID \
    -H 'Content-Type: application/json' \
    -H 'anthropic-version: 2026-10-21' \
    -H 'anthropic-beta: experimental-claude-tag-2026-10-21' \
    -H "Authorization: Bearer $ANTHROPIC_API_KEY" \
    -d '{
          "match": {
            "hosts": [
              "example.com",
              "*.example.com"
            ]
          }
        }'
```

##### Response (200)

```json
{
  "id": "apr_01SvpyRQK3nN6eH9uhRA7n1q",
  "action": {
    "type": "allow"
  },
  "bundle_id": "capp_011CZkZjLP1cWxj5EtMmdgbq",
  "created_at": "2026-12-01T17:00:00Z",
  "match": {
    "condition": null,
    "hosts": [
      "example.com"
    ],
    "methods": [
      "GET",
      "HEAD",
      "OPTIONS"
    ],
    "path_patterns": [
      "^/docs(/|$)"
    ],
    "ports": [
      443
    ]
  },
  "read_only": false,
  "type": "bundle_domain",
  "updated_at": "2026-12-01T17:00:00Z"
}
```
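
A sketch of changing `action` from allow to block, sending `ports`, `methods`, and `path_patterns` in the same request. The `switch_to_block` name and the choice of null for all three fields are assumptions, as is that the rule's `hosts` is not `["*"]`, which a block cannot use.

```bash
# Hypothetical helper: turns an allow rule into a block rule.
# Assumption: the rule's hosts list is not ["*"].
switch_to_block() {
  # Null covers every port, method, and path. hosts is omitted, so it is unchanged.
  curl "https://api.anthropic.com/v1/organizations/claude_tag/bundles/$BUNDLE_ID/domains/$DOMAIN_ID" \
    -H 'Content-Type: application/json' \
    -H 'anthropic-version: 2026-10-21' \
    -H 'anthropic-beta: experimental-claude-tag-2026-10-21' \
    -H "Authorization: Bearer $ANTHROPIC_API_KEY" \
    -d '{
          "action": { "type": "block" },
          "match": {
            "ports": null,
            "methods": null,
            "path_patterns": null
          }
        }'
}
```

Going the other way, from block to allow, needs an explicit list such as `"ports": [443]`, because `ports` cannot be null for an allow.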

### Delete Bundle Domain

**DELETE** `/v1/organizations/claude_tag/bundles/{bundle_id}/domains/{domain_id}`

Delete a Bundle Domain. Requests that it allowed or blocked are then decided by whatever else covers them.

#### Path parameters

- `bundle_id: string`

  The Bundle's identifier, starting with `capp_`.

- `domain_id: string`

  The Bundle Domain's identifier, starting with `apr_`.

#### Headers

- `"anthropic-version": optional string`

  The version of the Claude API you want to use.

  Read more about versioning and our version history [here](https://platform.claude.com/docs/en/api/versioning?sdk=http).

- `"anthropic-beta": optional array of AnthropicBeta`

  This endpoint is in beta: requests must send `experimental-claude-tag-2026-10-21` in this header.

  - `string`

  - `"computer-use-2024-10-22"`

  - `"computer-use-2025-01-24"`

  - `"output-128k-2025-02-19"`

  - `"mcp-client-2025-04-04"`

  - `"mcp-client-2025-11-20"`

  - `"dev-full-thinking-2025-05-14"`

  - `"interleaved-thinking-2025-05-14"`

  - `"code-execution-2025-05-22"`

  - `"context-1m-2025-08-07"`

  - `"context-management-2025-06-27"`

  - `"model-context-window-exceeded-2025-08-26"`

  - `"fast-mode-2026-02-01"`

  - `"output-300k-2026-03-24"`

  - `"user-profiles-2026-03-24"`

  - `"user-profiles-2026-08-18"`

  - `"user-profiles-2026-09-04"`

  - `"advisor-tool-2026-03-01"`

  - `"managed-agents-2026-04-01"`

  - `"dreaming-2026-04-21"`

  - `"thinking-token-count-2026-05-13"`

  - `"server-side-fallback-2026-06-01"`

  - `"server-side-fallback-2026-07-01"`

  - `"fallback-credit-2026-06-01"`

  - `"fallback-credit-2026-07-01"`

  - `"agent-memory-2026-07-22"`

  - `"mid-conversation-tool-changes-2026-07-01"`

  - `"compact-2026-01-12"`

  - `"computer-use-2025-11-24"`

  - `"mcp-tunnels-2026-06-22"`

  - `"structured-outputs-2025-11-13"`

  - `"task-budgets-2026-03-13"`

  - `"thinking-display-updates-2026-08-18"`

  - `"mid-conversation-output-config-2026-07-01"`

  - `"thinking-binding-controls-2026-08-01"`

  - `"mid-conversation-system-clear-at-2026-08-21"`

  - `"compact-2026-09-04"`

  - `"inline-tools-2026-09-15"`

  - `"mcp-client-2026-09-15"`

  - `"ce-plugins-2026-09-01"`

  - `"spend-limit-reads-2026-09-26"`

  - `"telemetry-destinations-2026-08-11"`

  - `"webhooks-2026-10-07"`

  - `"admin-user-sign-out-2026-10-08"`

  - `"message-threads-2026-08-12"`

  - `"analytics-usage-cost-2026-08-24"`

  - `"experimental-claude-tag-2026-10-21"`

  - `"admin-ip-allowlist-2026-10-22"`

  - `"ce-claude-code-managed-settings-2026-10-06"`

  - `"ce-connectors-2026-09-16"`

  - `"ce-project-tags-2026-10-09"`

  - `"efs-2026-10-01"`

  - `"google-managed-data-controls-2026-09-01"`

  - `"mcp-client-2026-11-21"`

  - `"platform-efs-attestation-2026-11-05"`

  - `"resumption-2026-10-08"`

  - `"thinking-display-titles-2026-12-01"`

  - `"user-profiles-billing-2026-10-01"`

#### Returns

- `BetaClaudeTagDeletedBundleDomain object`

  Confirms that a Bundle Domain was deleted.

  - `type: "bundle_domain_deleted"`

  - `bundle_domain_id: string`

    The identifier of the deleted Bundle Domain.

#### Errors

Any method can also return the general [HTTP errors](https://platform.claude.com/docs/en/api/errors?sdk=http).

Each code below is the value of `error.details.error_code` in the response body.

- `bundle_attachment_not_supported` (HTTP status 400)

  The Bundle has an attachment that this API cannot edit, so the Bundle can be changed only in claude.ai.

- `bundle_on_call` (HTTP status 400)

  This Bundle is managed in claude.ai and can't be changed through the API.

- `domain_read_only` (HTTP status 400)

  The Bundle Domain is read-only.

- `api_key_scope_missing` (HTTP status 403)

  The API key lacks the scope the request needs: `read:claude_tag` for a read, `write:claude_tag` for a change.

- `claude_tag_writes_not_enabled` (HTTP status 403)

  Changes through the Claude Tag API are not enabled for the organization.

- `compliance_configuration_restricted` (HTTP status 403)

  The organization's compliance configuration does not let Claude Tag store anything new.

- `organization_level_scoped_api_key_required` (HTTP status 403)

  The credential is not a scoped API key that is bound at the organization level.

- `slack_channel_set_up_settings_conflict` (HTTP status 409)

  The request set up the channel, but something else then changed or removed it. No part of `settings` was stored.

#### Example

```bash
curl https://api.anthropic.com/v1/organizations/claude_tag/bundles/$BUNDLE_ID/domains/$DOMAIN_ID \
    -X DELETE \
    -H 'anthropic-version: 2026-10-21' \
    -H 'anthropic-beta: experimental-claude-tag-2026-10-21' \
    -H "Authorization: Bearer $ANTHROPIC_API_KEY"
```

##### Response (200)

```json
{
  "bundle_domain_id": "bundle_domain_id",
  "type": "bundle_domain_deleted"
}
```
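
One way to act on the error codes for this endpoint is to capture the HTTP status alongside the body and branch on `error.details.error_code`. This is a minimal sketch: the `delete_domain` helper and its messages are hypothetical, and the `sed` extraction assumes `error_code` appears once in the body.

```bash
# Hypothetical helper: delete a Bundle Domain and explain a failure.
delete_domain() {
  local bundle_id="$1" domain_id="$2" response status body code
  # -w appends the HTTP status on its own line after the body.
  response=$(curl -sS -X DELETE -w '\n%{http_code}' \
    "https://api.anthropic.com/v1/organizations/claude_tag/bundles/$bundle_id/domains/$domain_id" \
    -H 'anthropic-version: 2026-10-21' \
    -H 'anthropic-beta: experimental-claude-tag-2026-10-21' \
    -H "Authorization: Bearer $ANTHROPIC_API_KEY") || return 1
  status=$(printf '%s\n' "$response" | tail -n 1)
  body=$(printf '%s\n' "$response" | sed '$d')

  if [ "$status" = 200 ]; then
    echo "deleted $domain_id"
    return 0
  fi

  # Assumption: "error_code" occurs once in the body.
  code=$(printf '%s\n' "$body" | sed -n 's/.*"error_code" *: *"\([^"]*\)".*/\1/p')
  case "$code" in
    bundle_attachment_not_supported|bundle_on_call)
      echo "change this Bundle in claude.ai" >&2 ;;
    domain_read_only)
      echo "the Bundle Domain is read-only" >&2 ;;
    api_key_scope_missing)
      echo "the API key needs write:claude_tag" >&2 ;;
    *)
      echo "HTTP $status: ${code:-unknown}" >&2 ;;
  esac
  return 1
}
```

Call it as `delete_domain "$BUNDLE_ID" "$DOMAIN_ID"`. A production client would use a JSON parser instead of `sed`.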

## Organization › Claude Tag › Bundles › Targets

### List Bundle Targets

**GET** `/v1/organizations/claude_tag/bundles/{bundle_id}/targets`

List the Slack channels and Slack workspaces a Bundle is attached to, newest first by `created_at`. Only channels and workspaces the organization owns are listed; an attachment to anything else has no Bundle Target.

#### Path parameters

- `bundle_id: string`

  The Bundle's identifier, starting with `capp_`.

#### Query parameters

- `limit: optional number`

  Number of items to return per page, between 1 and 100. Defaults to 20.

  format: int32, maximum: 100

- `page: optional string`

  Opaque cursor from a previous response's `next_page`.

#### Headers

- `"anthropic-version": optional string`

  The version of the Claude API you want to use.

  Read more about versioning and our version history [here](https://platform.claude.com/docs/en/api/versioning?sdk=http).

- `"anthropic-beta": optional array of AnthropicBeta`

  This endpoint is in beta: requests must send `experimental-claude-tag-2026-10-21` in this header.

  - `string`

  - `"computer-use-2024-10-22"`

  - `"computer-use-2025-01-24"`

  - `"output-128k-2025-02-19"`

  - `"mcp-client-2025-04-04"`

  - `"mcp-client-2025-11-20"`

  - `"dev-full-thinking-2025-05-14"`

  - `"interleaved-thinking-2025-05-14"`

  - `"code-execution-2025-05-22"`

  - `"context-1m-2025-08-07"`

  - `"context-management-2025-06-27"`

  - `"model-context-window-exceeded-2025-08-26"`

  - `"fast-mode-2026-02-01"`

  - `"output-300k-2026-03-24"`

  - `"user-profiles-2026-03-24"`

  - `"user-profiles-2026-08-18"`

  - `"user-profiles-2026-09-04"`

  - `"advisor-tool-2026-03-01"`

  - `"managed-agents-2026-04-01"`

  - `"dreaming-2026-04-21"`

  - `"thinking-token-count-2026-05-13"`

  - `"server-side-fallback-2026-06-01"`

  - `"server-side-fallback-2026-07-01"`

  - `"fallback-credit-2026-06-01"`

  - `"fallback-credit-2026-07-01"`

  - `"agent-memory-2026-07-22"`

  - `"mid-conversation-tool-changes-2026-07-01"`

  - `"compact-2026-01-12"`

  - `"computer-use-2025-11-24"`

  - `"mcp-tunnels-2026-06-22"`

  - `"structured-outputs-2025-11-13"`

  - `"task-budgets-2026-03-13"`

  - `"thinking-display-updates-2026-08-18"`

  - `"mid-conversation-output-config-2026-07-01"`

  - `"thinking-binding-controls-2026-08-01"`

  - `"mid-conversation-system-clear-at-2026-08-21"`

  - `"compact-2026-09-04"`

  - `"inline-tools-2026-09-15"`

  - `"mcp-client-2026-09-15"`

  - `"ce-plugins-2026-09-01"`

  - `"spend-limit-reads-2026-09-26"`

  - `"telemetry-destinations-2026-08-11"`

  - `"webhooks-2026-10-07"`

  - `"admin-user-sign-out-2026-10-08"`

  - `"message-threads-2026-08-12"`

  - `"analytics-usage-cost-2026-08-24"`

  - `"experimental-claude-tag-2026-10-21"`

  - `"admin-ip-allowlist-2026-10-22"`

  - `"ce-claude-code-managed-settings-2026-10-06"`

  - `"ce-connectors-2026-09-16"`

  - `"ce-project-tags-2026-10-09"`

  - `"efs-2026-10-01"`

  - `"google-managed-data-controls-2026-09-01"`

  - `"mcp-client-2026-11-21"`

  - `"platform-efs-attestation-2026-11-05"`

  - `"resumption-2026-10-08"`

  - `"thinking-display-titles-2026-12-01"`

  - `"user-profiles-billing-2026-10-01"`

#### Returns

- `data: array of BetaClaudeTagBundleTarget`

  Bundle Targets on this page, newest first.

  - `BetaClaudeTagSlackChannelBundleTarget object`

    One Bundle attached to one Slack channel. The Bundle can be used in that channel only.

    - `type: "slack_channel"`

    - `id: string`

      The Bundle Target's opaque identifier, starting with `btgt_`. It is unique across Bundle Targets, and the same Bundle and target always produce the same identifier, even after a detach and reattach.

    - `created_at: string`

      Time the Bundle was attached.

      format: date-time

    - `slack_channel_id: string`

      The identifier of the Slack channel the Bundle is attached to, starting with `slch_`. It is the channel object's `id`, not Slack's `channel_id`.

  - `BetaClaudeTagSlackWorkspaceBundleTarget object`

    One Bundle attached to one Slack workspace. The Bundle can be used in the workspace and in every channel in it.

    - `type: "slack_workspace"`

    - `id: string`

      The Bundle Target's opaque identifier, starting with `btgt_`. It is unique across Bundle Targets, and the same Bundle and target always produce the same identifier, even after a detach and reattach.

    - `created_at: string`

      Time the Bundle was attached.

      format: date-time

    - `slack_workspace_id: string`

      The identifier of the Slack workspace the Bundle is attached to, starting with `slws_`.

- `next_page: string or null`

  Cursor for the next page. Null on the last page.

#### Errors

Any method can also return the general [HTTP errors](https://platform.claude.com/docs/en/api/errors?sdk=http).

Each code below is the value of `error.details.error_code` in the response body.

- `api_key_scope_missing` (HTTP status 403)

  The API key lacks the scope the request needs: `read:claude_tag` for a read, `write:claude_tag` for a change.

- `claude_tag_writes_not_enabled` (HTTP status 403)

  Changes through the Claude Tag API are not enabled for the organization.

- `compliance_configuration_restricted` (HTTP status 403)

  The organization's compliance configuration does not let Claude Tag store anything new.

- `organization_level_scoped_api_key_required` (HTTP status 403)

  The credential is not a scoped API key that is bound at the organization level.

#### Example

```bash
curl https://api.anthropic.com/v1/organizations/claude_tag/bundles/$BUNDLE_ID/targets \
    -H 'anthropic-version: 2026-10-21' \
    -H 'anthropic-beta: experimental-claude-tag-2026-10-21' \
    -H "Authorization: Bearer $ANTHROPIC_API_KEY"
```

##### Response (200)

```json
{
  "data": [
    {
      "id": "id",
      "created_at": "2019-12-27T18:11:19.117Z",
      "slack_channel_id": "slack_channel_id",
      "type": "slack_channel"
    }
  ],
  "next_page": "next_page"
}
```
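
To read every Bundle Target, pass each response's `next_page` back as `page` until it is null. A minimal sketch of that loop follows; the `list_all_targets` helper is hypothetical, and the `sed` extraction assumes the cursor contains no escaped quotes.

```bash
# Hypothetical helper: print the raw JSON of every page of Bundle Targets.
list_all_targets() {
  local bundle_id="$1" page="" body
  while :; do
    # Rebuild the query arguments; send `page` only after the first request.
    set -- --data-urlencode "limit=100"
    if [ -n "$page" ]; then
      set -- "$@" --data-urlencode "page=$page"
    fi
    # -G moves the --data-urlencode pairs into the query string.
    body=$(curl -sS --fail -G \
      "https://api.anthropic.com/v1/organizations/claude_tag/bundles/$bundle_id/targets" \
      "$@" \
      -H 'anthropic-version: 2026-10-21' \
      -H 'anthropic-beta: experimental-claude-tag-2026-10-21' \
      -H "Authorization: Bearer $ANTHROPIC_API_KEY") || return 1
    printf '%s\n' "$body"
    # Assumption: no escaped quotes in the cursor. A null cursor does not
    # match the pattern, so `page` ends up empty on the last page.
    page=$(printf '%s\n' "$body" | sed -n 's/.*"next_page" *: *"\([^"]*\)".*/\1/p')
    [ -n "$page" ] || break
  done
}
```

Because the cursor is opaque, the sketch URL-encodes it and never inspects its contents.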

### Attach Bundle

**POST** `/v1/organizations/claude_tag/bundles/{bundle_id}/targets`

Attach a Bundle to a Slack channel or a Slack workspace. A Bundle attached to a workspace can be used in the workspace and in every channel in it. Attaching a Bundle to a channel or workspace it is already attached to returns the existing Bundle Target. The channel or workspace must already be set up: attaching never sets up a channel. A Bundle cannot be attached to a group direct message; the request returns 400.

#### Path parameters

- `bundle_id: string`

  The Bundle's identifier, starting with `capp_`.

#### Headers

- `"anthropic-version": optional string`

  The version of the Claude API you want to use.

  Read more about versioning and our version history [here](https://platform.claude.com/docs/en/api/versioning?sdk=http).

- `"anthropic-beta": optional array of AnthropicBeta`

  This endpoint is in beta: requests must send `experimental-claude-tag-2026-10-21` in this header.

  - `string`

  - `"computer-use-2024-10-22"`

  - `"computer-use-2025-01-24"`

  - `"output-128k-2025-02-19"`

  - `"mcp-client-2025-04-04"`

  - `"mcp-client-2025-11-20"`

  - `"dev-full-thinking-2025-05-14"`

  - `"interleaved-thinking-2025-05-14"`

  - `"code-execution-2025-05-22"`

  - `"context-1m-2025-08-07"`

  - `"context-management-2025-06-27"`

  - `"model-context-window-exceeded-2025-08-26"`

  - `"fast-mode-2026-02-01"`

  - `"output-300k-2026-03-24"`

  - `"user-profiles-2026-03-24"`

  - `"user-profiles-2026-08-18"`

  - `"user-profiles-2026-09-04"`

  - `"advisor-tool-2026-03-01"`

  - `"managed-agents-2026-04-01"`

  - `"dreaming-2026-04-21"`

  - `"thinking-token-count-2026-05-13"`

  - `"server-side-fallback-2026-06-01"`

  - `"server-side-fallback-2026-07-01"`

  - `"fallback-credit-2026-06-01"`

  - `"fallback-credit-2026-07-01"`

  - `"agent-memory-2026-07-22"`

  - `"mid-conversation-tool-changes-2026-07-01"`

  - `"compact-2026-01-12"`

  - `"computer-use-2025-11-24"`

  - `"mcp-tunnels-2026-06-22"`

  - `"structured-outputs-2025-11-13"`

  - `"task-budgets-2026-03-13"`

  - `"thinking-display-updates-2026-08-18"`

  - `"mid-conversation-output-config-2026-07-01"`

  - `"thinking-binding-controls-2026-08-01"`

  - `"mid-conversation-system-clear-at-2026-08-21"`

  - `"compact-2026-09-04"`

  - `"inline-tools-2026-09-15"`

  - `"mcp-client-2026-09-15"`

  - `"ce-plugins-2026-09-01"`

  - `"spend-limit-reads-2026-09-26"`

  - `"telemetry-destinations-2026-08-11"`

  - `"webhooks-2026-10-07"`

  - `"admin-user-sign-out-2026-10-08"`

  - `"message-threads-2026-08-12"`

  - `"analytics-usage-cost-2026-08-24"`

  - `"experimental-claude-tag-2026-10-21"`

  - `"admin-ip-allowlist-2026-10-22"`

  - `"ce-claude-code-managed-settings-2026-10-06"`

  - `"ce-connectors-2026-09-16"`

  - `"ce-project-tags-2026-10-09"`

  - `"efs-2026-10-01"`

  - `"google-managed-data-controls-2026-09-01"`

  - `"mcp-client-2026-11-21"`

  - `"platform-efs-attestation-2026-11-05"`

  - `"resumption-2026-10-08"`

  - `"thinking-display-titles-2026-12-01"`

  - `"user-profiles-billing-2026-10-01"`

#### Body parameters

- `target: BetaClaudeTagBundleTargetCreate`

  - `BetaClaudeTagSlackChannelBundleTargetCreate object`

    Attach the Bundle to a Slack channel.

    - `type: "slack_channel"`

    - `slack_channel_id: string`

      The identifier of the Slack channel to attach the Bundle to, starting with `slch_`. It is the channel object's `id`, not Slack's `channel_id`.

      minLength: 8, maxLength: 64

  - `BetaClaudeTagSlackWorkspaceBundleTargetCreate object`

    Attach the Bundle to a Slack workspace.

    - `type: "slack_workspace"`

    - `slack_workspace_id: string`

      The identifier of the Slack workspace to attach the Bundle to, starting with `slws_`.

      minLength: 8, maxLength: 64
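
The identifier prefix indicates which of the two body shapes applies, so a client can choose the shape and check the length limits before sending. In this minimal sketch, the `target_body` helper is hypothetical. It assumes the object is sent as the top-level request body, as in this endpoint's curl example, and that identifiers need no JSON escaping.

```bash
# Hypothetical helper: print the Attach Bundle request body for an identifier.
target_body() {
  local id="$1" type
  # Enforce minLength 8 and maxLength 64.
  if [ "${#id}" -lt 8 ] || [ "${#id}" -gt 64 ]; then
    echo "identifier must be 8 to 64 characters" >&2
    return 1
  fi
  case "$id" in
    slch_*) type=slack_channel ;;
    slws_*) type=slack_workspace ;;
    *) echo "expected a slch_ or slws_ identifier" >&2; return 1 ;;
  esac
  # In both shapes the field name is the type followed by "_id".
  # Assumption: the identifier needs no JSON escaping.
  printf '{"type": "%s", "%s_id": "%s"}\n' "$type" "$type" "$id"
}
```

For example, `target_body slch_01SvpyRQK3nN6eH9uhRA7n1q` prints `{"type": "slack_channel", "slack_channel_id": "slch_01SvpyRQK3nN6eH9uhRA7n1q"}`.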

#### Returns

- `BetaClaudeTagBundleTarget = BetaClaudeTagSlackChannelBundleTarget or BetaClaudeTagSlackWorkspaceBundleTarget`

  One Bundle attached to one Slack channel or one Slack workspace. More target types may be added in the future.

  - `BetaClaudeTagSlackChannelBundleTarget object`

    One Bundle attached to one Slack channel. The Bundle can be used in that channel only.

    - `type: "slack_channel"`

    - `id: string`

      The Bundle Target's opaque identifier, starting with `btgt_`. It is unique across Bundle Targets, and the same Bundle and target always produce the same identifier, even after a detach and reattach.

    - `created_at: string`

      Time the Bundle was attached.

      format: date-time

    - `slack_channel_id: string`

      The identifier of the Slack channel the Bundle is attached to, starting with `slch_`. It is the channel object's `id`, not Slack's `channel_id`.

  - `BetaClaudeTagSlackWorkspaceBundleTarget object`

    One Bundle attached to one Slack workspace. The Bundle can be used in the workspace and in every channel in it.

    - `type: "slack_workspace"`

    - `id: string`

      The Bundle Target's opaque identifier, starting with `btgt_`. It is unique across Bundle Targets, and the same Bundle and target always produce the same identifier, even after a detach and reattach.

    - `created_at: string`

      Time the Bundle was attached.

      format: date-time

    - `slack_workspace_id: string`

      The identifier of the Slack workspace the Bundle is attached to, starting with `slws_`.

#### Errors

Any method can also return the general [HTTP errors](https://platform.claude.com/docs/en/api/errors?sdk=http).

Each code below is the value of `error.details.error_code` in the response body.

- `api_key_scope_missing` (HTTP status 403)

  The API key lacks the scope the request needs: `read:claude_tag` for a read, `write:claude_tag` for a change.

- `claude_tag_writes_not_enabled` (HTTP status 403)

  Changes through the Claude Tag API are not enabled for the organization.

- `compliance_configuration_restricted` (HTTP status 403)

  The organization's compliance configuration does not let Claude Tag store anything new.

- `organization_level_scoped_api_key_required` (HTTP status 403)

  The credential is not a scoped API key that is bound at the organization level.

#### Example

```bash
curl https://api.anthropic.com/v1/organizations/claude_tag/bundles/$BUNDLE_ID/targets \
    -H 'Content-Type: application/json' \
    -H 'anthropic-version: 2026-10-21' \
    -H 'anthropic-beta: experimental-claude-tag-2026-10-21' \
    -H "Authorization: Bearer $ANTHROPIC_API_KEY" \
    -d '{
          "slack_channel_id": "slch_01SvpyRQK3nN6eH9uhRA7n1q",
          "type": "slack_channel"
        }'
```

##### Response (200)

```json
{
  "id": "id",
  "created_at": "2019-12-27T18:11:19.117Z",
  "slack_channel_id": "slack_channel_id",
  "type": "slack_channel"
}
```
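
The request above attaches to a channel. Attaching to a workspace and keeping the returned `btgt_` identifier might look like this minimal sketch. The `attach_workspace` helper is hypothetical, and the `sed` extraction assumes the response is a single flat object with one `id` key.

```bash
# Hypothetical helper: attach a Bundle to a workspace and print the Bundle Target id.
attach_workspace() {
  local bundle_id="$1" workspace_id="$2" body
  # -d makes curl send a POST request.
  body=$(curl -sS --fail \
    "https://api.anthropic.com/v1/organizations/claude_tag/bundles/$bundle_id/targets" \
    -H 'Content-Type: application/json' \
    -H 'anthropic-version: 2026-10-21' \
    -H 'anthropic-beta: experimental-claude-tag-2026-10-21' \
    -H "Authorization: Bearer $ANTHROPIC_API_KEY" \
    -d "{\"type\": \"slack_workspace\", \"slack_workspace_id\": \"$workspace_id\"}") || return 1
  # Assumption: the response has exactly one "id" key.
  printf '%s\n' "$body" | sed -n 's/.*"id" *: *"\([^"]*\)".*/\1/p'
}
```

Running `TARGET_ID=$(attach_workspace "$BUNDLE_ID" "$WORKSPACE_ID")` a second time should print the same identifier, because a repeated attach returns the existing Bundle Target.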

### Get Bundle Target

**GET** `/v1/organizations/claude_tag/bundles/{bundle_id}/targets/{target_id}`

Get one Bundle Target. Returns 404 when `target_id` identifies a Bundle Target of a different Bundle, or when the Bundle Target was detached.

#### Path parameters

- `bundle_id: string`

  The Bundle's identifier, starting with `capp_`.

- `target_id: string`

  The Bundle Target's identifier, starting with `btgt_`. Attach Bundle and List Bundle Targets return it. It is never the identifier of the channel or workspace.

#### Headers

- `"anthropic-version": optional string`

  The version of the Claude API you want to use.

  Read more about versioning and our version history [here](https://platform.claude.com/docs/en/api/versioning?sdk=http).

- `"anthropic-beta": optional array of AnthropicBeta`

  This endpoint is in beta: requests must send `experimental-claude-tag-2026-10-21` in this header.

  - `string`

  - `"computer-use-2024-10-22"`

  - `"computer-use-2025-01-24"`

  - `"output-128k-2025-02-19"`

  - `"mcp-client-2025-04-04"`

  - `"mcp-client-2025-11-20"`

  - `"dev-full-thinking-2025-05-14"`

  - `"interleaved-thinking-2025-05-14"`

  - `"code-execution-2025-05-22"`

  - `"context-1m-2025-08-07"`

  - `"context-management-2025-06-27"`

  - `"model-context-window-exceeded-2025-08-26"`

  - `"fast-mode-2026-02-01"`

  - `"output-300k-2026-03-24"`

  - `"user-profiles-2026-03-24"`

  - `"user-profiles-2026-08-18"`

  - `"user-profiles-2026-09-04"`

  - `"advisor-tool-2026-03-01"`

  - `"managed-agents-2026-04-01"`

  - `"dreaming-2026-04-21"`

  - `"thinking-token-count-2026-05-13"`

  - `"server-side-fallback-2026-06-01"`

  - `"server-side-fallback-2026-07-01"`

  - `"fallback-credit-2026-06-01"`

  - `"fallback-credit-2026-07-01"`

  - `"agent-memory-2026-07-22"`

  - `"mid-conversation-tool-changes-2026-07-01"`

  - `"compact-2026-01-12"`

  - `"computer-use-2025-11-24"`

  - `"mcp-tunnels-2026-06-22"`

  - `"structured-outputs-2025-11-13"`

  - `"task-budgets-2026-03-13"`

  - `"thinking-display-updates-2026-08-18"`

  - `"mid-conversation-output-config-2026-07-01"`

  - `"thinking-binding-controls-2026-08-01"`

  - `"mid-conversation-system-clear-at-2026-08-21"`

  - `"compact-2026-09-04"`

  - `"inline-tools-2026-09-15"`

  - `"mcp-client-2026-09-15"`

  - `"ce-plugins-2026-09-01"`

  - `"spend-limit-reads-2026-09-26"`

  - `"telemetry-destinations-2026-08-11"`

  - `"webhooks-2026-10-07"`

  - `"admin-user-sign-out-2026-10-08"`

  - `"message-threads-2026-08-12"`

  - `"analytics-usage-cost-2026-08-24"`

  - `"experimental-claude-tag-2026-10-21"`

  - `"admin-ip-allowlist-2026-10-22"`

  - `"ce-claude-code-managed-settings-2026-10-06"`

  - `"ce-connectors-2026-09-16"`

  - `"ce-project-tags-2026-10-09"`

  - `"efs-2026-10-01"`

  - `"google-managed-data-controls-2026-09-01"`

  - `"mcp-client-2026-11-21"`

  - `"platform-efs-attestation-2026-11-05"`

  - `"resumption-2026-10-08"`

  - `"thinking-display-titles-2026-12-01"`

  - `"user-profiles-billing-2026-10-01"`

#### Returns

- `BetaClaudeTagBundleTarget = BetaClaudeTagSlackChannelBundleTarget or BetaClaudeTagSlackWorkspaceBundleTarget`

  One Bundle attached to one Slack channel or one Slack workspace. More target types may be added in the future.

  - `BetaClaudeTagSlackChannelBundleTarget object`

    One Bundle attached to one Slack channel. The Bundle can be used in that channel only.

    - `type: "slack_channel"`

    - `id: string`

      The Bundle Target's opaque identifier, starting with `btgt_`. It is unique across Bundle Targets, and the same Bundle and target always produce the same identifier, even after a detach and reattach.

    - `created_at: string`

      Time the Bundle was attached.

      format: date-time

    - `slack_channel_id: string`

      The identifier of the Slack channel the Bundle is attached to, starting with `slch_`. It is the channel object's `id`, not Slack's `channel_id`.

  - `BetaClaudeTagSlackWorkspaceBundleTarget object`

    One Bundle attached to one Slack workspace. The Bundle can be used in the workspace and in every channel in it.

    - `type: "slack_workspace"`

    - `id: string`

      The Bundle Target's opaque identifier, starting with `btgt_`. It is unique across Bundle Targets, and the same Bundle and target always produce the same identifier, even after a detach and reattach.

    - `created_at: string`

      Time the Bundle was attached.

      format: date-time

    - `slack_workspace_id: string`

      The identifier of the Slack workspace the Bundle is attached to, starting with `slws_`.
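
Because the response is a union keyed on `type` and new types can appear, a client may want to branch on `type` and tolerate values it does not recognize. The following is a minimal sketch; `json_field` and `describe_target` are hypothetical helpers that assume a single flat object with string values.

```bash
# Hypothetical helper: print string field $1 from the flat JSON object in $2.
# Assumption: each key occurs once and values contain no escaped quotes.
json_field() {
  printf '%s\n' "$2" | sed -n "s/.*\"$1\" *: *\"\([^\"]*\)\".*/\1/p"
}

# Hypothetical helper: describe one Bundle Target based on its `type`.
describe_target() {
  local target="$1" type
  type=$(json_field type "$target")
  case "$type" in
    slack_channel)
      echo "channel $(json_field slack_channel_id "$target")" ;;
    slack_workspace)
      echo "workspace $(json_field slack_workspace_id "$target")" ;;
    *)
      # Report unknown types instead of failing.
      echo "unrecognized target type: $type" ;;
  esac
}
```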

#### Errors

Any method can also return the general [HTTP errors](https://platform.claude.com/docs/en/api/errors?sdk=http).

Each code below is the value of `error.details.error_code` in the response body.

- `api_key_scope_missing` (HTTP status 403)

  The API key lacks the scope the request needs: `read:claude_tag` for a read, `write:claude_tag` for a change.

- `claude_tag_writes_not_enabled` (HTTP status 403)

  Changes through the Claude Tag API are not enabled for the organization.

- `compliance_configuration_restricted` (HTTP status 403)

  The organization's compliance configuration does not let Claude Tag store anything new.

- `organization_level_scoped_api_key_required` (HTTP status 403)

  The credential is not a scoped API key that is bound at the organization level.

#### Example

```bash
curl https://api.anthropic.com/v1/organizations/claude_tag/bundles/$BUNDLE_ID/targets/$TARGET_ID \
    -H 'anthropic-version: 2026-10-21' \
    -H 'anthropic-beta: experimental-claude-tag-2026-10-21' \
    -H "Authorization: Bearer $ANTHROPIC_API_KEY"
```

##### Response (200)

```json
{
  "id": "id",
  "created_at": "2019-12-27T18:11:19.117Z",
  "slack_channel_id": "slack_channel_id",
  "type": "slack_channel"
}
```
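
Since a detached Bundle Target returns 404, the status code alone can serve as an attachment check. In this minimal sketch, the `target_exists` helper and its exit codes are hypothetical.

```bash
# Hypothetical helper. Exit codes (assumed convention):
# 0 = found, 1 = not found (404), 2 = any other outcome.
target_exists() {
  local bundle_id="$1" target_id="$2" status
  # Discard the body and keep only the HTTP status.
  status=$(curl -sS -o /dev/null -w '%{http_code}' \
    "https://api.anthropic.com/v1/organizations/claude_tag/bundles/$bundle_id/targets/$target_id" \
    -H 'anthropic-version: 2026-10-21' \
    -H 'anthropic-beta: experimental-claude-tag-2026-10-21' \
    -H "Authorization: Bearer $ANTHROPIC_API_KEY") || return 2
  case "$status" in
    200) return 0 ;;
    404) return 1 ;;
    *) echo "unexpected HTTP status $status" >&2; return 2 ;;
  esac
}
```

The status code does not distinguish a detached Bundle Target from one that belongs to a different Bundle, so the helper treats both as not found.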

### Detach Bundle

**DELETE** `/v1/organizations/claude_tag/bundles/{bundle_id}/targets/{target_id}`

Detach a Bundle from a Slack channel or a Slack workspace. A repeated detach returns 404.

#### Path parameters

- `bundle_id: string`

  The Bundle's identifier, starting with `capp_`.

- `target_id: string`

  The Bundle Target's identifier, starting with `btgt_`. Attach Bundle and List Bundle Targets return it. It is never the identifier of the channel or workspace.

#### Headers

- `"anthropic-version": optional string`

  The version of the Claude API you want to use.

  Read more about versioning and our version history [here](https://platform.claude.com/docs/en/api/versioning?sdk=http).

- `"anthropic-beta": optional array of AnthropicBeta`

  This endpoint is in beta: requests must send `experimental-claude-tag-2026-10-21` in this header.

  - `string`

  - `"computer-use-2024-10-22"`

  - `"computer-use-2025-01-24"`

  - `"output-128k-2025-02-19"`

  - `"mcp-client-2025-04-04"`

  - `"mcp-client-2025-11-20"`

  - `"dev-full-thinking-2025-05-14"`

  - `"interleaved-thinking-2025-05-14"`

  - `"code-execution-2025-05-22"`

  - `"context-1m-2025-08-07"`

  - `"context-management-2025-06-27"`

  - `"model-context-window-exceeded-2025-08-26"`

  - `"fast-mode-2026-02-01"`

  - `"output-300k-2026-03-24"`

  - `"user-profiles-2026-03-24"`

  - `"user-profiles-2026-08-18"`

  - `"user-profiles-2026-09-04"`

  - `"advisor-tool-2026-03-01"`

  - `"managed-agents-2026-04-01"`

  - `"dreaming-2026-04-21"`

  - `"thinking-token-count-2026-05-13"`

  - `"server-side-fallback-2026-06-01"`

  - `"server-side-fallback-2026-07-01"`

  - `"fallback-credit-2026-06-01"`

  - `"fallback-credit-2026-07-01"`

  - `"agent-memory-2026-07-22"`

  - `"mid-conversation-tool-changes-2026-07-01"`

  - `"compact-2026-01-12"`

  - `"computer-use-2025-11-24"`

  - `"mcp-tunnels-2026-06-22"`

  - `"structured-outputs-2025-11-13"`

  - `"task-budgets-2026-03-13"`

  - `"thinking-display-updates-2026-08-18"`

  - `"mid-conversation-output-config-2026-07-01"`

  - `"thinking-binding-controls-2026-08-01"`

  - `"mid-conversation-system-clear-at-2026-08-21"`

  - `"compact-2026-09-04"`

  - `"inline-tools-2026-09-15"`

  - `"mcp-client-2026-09-15"`

  - `"ce-plugins-2026-09-01"`

  - `"spend-limit-reads-2026-09-26"`

  - `"telemetry-destinations-2026-08-11"`

  - `"webhooks-2026-10-07"`

  - `"admin-user-sign-out-2026-10-08"`

  - `"message-threads-2026-08-12"`

  - `"analytics-usage-cost-2026-08-24"`

  - `"experimental-claude-tag-2026-10-21"`

  - `"admin-ip-allowlist-2026-10-22"`

  - `"ce-claude-code-managed-settings-2026-10-06"`

  - `"ce-connectors-2026-09-16"`

  - `"ce-project-tags-2026-10-09"`

  - `"efs-2026-10-01"`

  - `"google-managed-data-controls-2026-09-01"`

  - `"mcp-client-2026-11-21"`

  - `"platform-efs-attestation-2026-11-05"`

  - `"resumption-2026-10-08"`

  - `"thinking-display-titles-2026-12-01"`

  - `"user-profiles-billing-2026-10-01"`

#### Returns

- `BetaClaudeTagDeletedBundleTarget object`

  Confirms that a Bundle was detached.

  - `type: "bundle_target_deleted"`

  - `bundle_target_id: string`

    The identifier of the detached Bundle Target.

  - `id: string`

    **Deprecated**: Use `bundle_target_id` instead, which always has the same value as `id`.

    The identifier of the detached Bundle Target.

#### Errors

Any method can also return the general [HTTP errors](https://platform.claude.com/docs/en/api/errors?sdk=http).

Each code below is the value of `error.details.error_code` in the response body.

- `api_key_scope_missing` (HTTP status 403)

  The API key lacks the scope the request needs: `read:claude_tag` for a read, `write:claude_tag` for a change.

- `claude_tag_writes_not_enabled` (HTTP status 403)

  Changes through the Claude Tag API are not enabled for the organization.

- `compliance_configuration_restricted` (HTTP status 403)

  The organization's compliance configuration does not let Claude Tag store anything new.

- `organization_level_scoped_api_key_required` (HTTP status 403)

  The credential is not a scoped API key that is bound at the organization level.

#### Example

```bash
curl https://api.anthropic.com/v1/organizations/claude_tag/bundles/$BUNDLE_ID/targets/$TARGET_ID \
    -X DELETE \
    -H 'anthropic-version: 2026-10-21' \
    -H 'anthropic-beta: experimental-claude-tag-2026-10-21' \
    -H "Authorization: Bearer $ANTHROPIC_API_KEY"
```

##### Response (200)

```json
{
  "id": "id",
  "bundle_target_id": "bundle_target_id",
  "type": "bundle_target_deleted"
}
```
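
A repeated detach returns 404, so a script that may be rerun can treat that status as already done. In this minimal sketch, the `ensure_detached` helper is hypothetical, and it assumes the identifiers passed in are correct.

```bash
# Hypothetical helper: detach a Bundle and succeed if it is already detached.
ensure_detached() {
  local bundle_id="$1" target_id="$2" status
  # Discard the body and keep only the HTTP status.
  status=$(curl -sS -X DELETE -o /dev/null -w '%{http_code}' \
    "https://api.anthropic.com/v1/organizations/claude_tag/bundles/$bundle_id/targets/$target_id" \
    -H 'anthropic-version: 2026-10-21' \
    -H 'anthropic-beta: experimental-claude-tag-2026-10-21' \
    -H "Authorization: Bearer $ANTHROPIC_API_KEY") || return 1
  case "$status" in
    200) echo "detached $target_id" ;;
    # Assumption: a 404 means an earlier detach, not a mistyped identifier.
    404) echo "already detached $target_id" ;;
    *) echo "detach failed with HTTP $status" >&2; return 1 ;;
  esac
}
```

Pass the `btgt_` identifier as the second argument, not the channel or workspace identifier.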