---
title: Pause Deployment
url: https://platform.claude.com/docs/en/api/beta/deployments/pause
---

# Pause Deployment

**POST** `/v1/deployments/{deployment_id}/pause`

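Pauses a deployment. While a deployment is paused, autonomous triggers are suppressed; manual runs are still permitted.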

## Path parameters

- `deployment_id: string`

  Unique identifier of the deployment to pause.

## Headers

- `"anthropic-version": optional string`

  The version of the Claude API you want to use.

  For details and our version history, see the [versioning documentation](https://platform.claude.com/docs/en/api/versioning?sdk=http).

- `"anthropic-beta": optional array of AnthropicBeta`

  This endpoint is in beta: requests must send `managed-agents-2026-04-01` in this header.

  - `string`

  - `"computer-use-2024-10-22"`

  - `"computer-use-2025-01-24"`

  - `"output-128k-2025-02-19"`

  - `"mcp-client-2025-04-04"`

  - `"mcp-client-2025-11-20"`

  - `"dev-full-thinking-2025-05-14"`

  - `"interleaved-thinking-2025-05-14"`

  - `"code-execution-2025-05-22"`

  - `"context-1m-2025-08-07"`

  - `"context-management-2025-06-27"`

  - `"model-context-window-exceeded-2025-08-26"`

  - `"fast-mode-2026-02-01"`

  - `"output-300k-2026-03-24"`

  - `"user-profiles-2026-03-24"`

  - `"user-profiles-2026-08-18"`

  - `"user-profiles-2026-09-04"`

  - `"advisor-tool-2026-03-01"`

  - `"managed-agents-2026-04-01"`

  - `"dreaming-2026-04-21"`

  - `"thinking-token-count-2026-05-13"`

  - `"server-side-fallback-2026-06-01"`

  - `"server-side-fallback-2026-07-01"`

  - `"fallback-credit-2026-06-01"`

  - `"fallback-credit-2026-07-01"`

  - `"agent-memory-2026-07-22"`

  - `"mid-conversation-tool-changes-2026-07-01"`

  - `"compact-2026-01-12"`

  - `"computer-use-2025-11-24"`

  - `"mcp-tunnels-2026-06-22"`

  - `"structured-outputs-2025-11-13"`

  - `"task-budgets-2026-03-13"`

  - `"thinking-display-updates-2026-08-18"`

  - `"mid-conversation-output-config-2026-07-01"`

  - `"thinking-binding-controls-2026-08-01"`

  - `"mid-conversation-system-clear-at-2026-08-21"`

  - `"compact-2026-09-04"`

  - `"inline-tools-2026-09-15"`

  - `"mcp-client-2026-09-15"`

  - `"ce-plugins-2026-09-01"`

  - `"spend-limit-reads-2026-09-26"`

  - `"telemetry-destinations-2026-08-11"`

  - `"webhooks-2026-10-07"`

  - `"admin-user-sign-out-2026-10-08"`

  - `"message-threads-2026-08-12"`

  - `"analytics-usage-cost-2026-08-24"`

  - `"experimental-claude-tag-2026-10-21"`

  - `"admin-ip-allowlist-2026-10-22"`

  - `"ce-claude-code-managed-settings-2026-10-06"`

  - `"ce-connectors-2026-09-16"`

  - `"ce-project-tags-2026-10-09"`

  - `"efs-2026-10-01"`

  - `"google-managed-data-controls-2026-09-01"`

  - `"mcp-client-2026-11-21"`

  - `"platform-efs-attestation-2026-11-05"`

  - `"resumption-2026-10-08"`

  - `"thinking-display-titles-2026-12-01"`

  - `"user-profiles-billing-2026-10-01"`

- `"anthropic-workspace-id": optional string`

  Optional header to select the Workspace for this request. The value is a Workspace ID (for example, `wrkspc_011CZkZaBF1tNoB5wlCeusgy`).

  Only needed for credentials that can act on more than one Workspace. A credential that belongs to a specific Workspace may omit it; if sent, it must match that Workspace.
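
The header rules above can be sketched as a small shell function: the beta header is always sent, and the Workspace header is sent only when a Workspace ID is supplied. This is a minimal sketch; `build_pause_headers` is a hypothetical helper name, the `anthropic-version` value is taken from this page's request examples, and authentication headers are left out.

```bash
# Hypothetical helper (not part of the API): print one request header per line.
# $1 (optional): Workspace ID, for credentials that can act on several Workspaces.
build_pause_headers() {
  local workspace_id="${1:-}"

  # Version value copied from this page's request examples.
  printf '%s\n' 'anthropic-version: 2026-10-21'

  # Required while this endpoint is in beta.
  printf '%s\n' 'anthropic-beta: managed-agents-2026-04-01'

  # Omit the Workspace header entirely when no ID is given.
  if [ -n "$workspace_id" ]; then
    printf 'anthropic-workspace-id: %s\n' "$workspace_id"
  fi
}

build_pause_headers 'wrkspc_011CZkZaBF1tNoB5wlCeusgy'
```

curl 7.55.0 and later can read one header per line from a file with `-H @filename`, so the output can be saved to a file and passed to a request that way.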

## Returns

- `BetaManagedAgentsDeployment object`

  A deployment is a configured instance of an agent. It binds the agent to everything needed to run it autonomously: an environment, credentials, initial events, and an optional schedule.

  - `type: "deployment"`

  - `id: string`

    Unique identifier for this deployment.

  - `agent: BetaManagedAgentsAgentReference`

    Reference to the agent this deployment runs, resolved to a concrete version.

    - `type: "agent"`

    - `id: string`

    - `version: number`

      format: int32

  - `archived_at: string or null`

    Time the deployment was archived. Null if not archived.

    format: date-time

  - `async_tools: BetaManagedAgentsSessionAsyncTools`

    Whether the agent can keep working and respond to messages while its tool calls run. Applies to each session created from this deployment.

    - `BetaManagedAgentsSessionAsyncToolsEnabled object`

      The agent can keep working while its tool calls run.

      - `type: "enabled"`

    - `BetaManagedAgentsSessionAsyncToolsDisabled object`

      The agent waits for the results of its tool calls before resuming work.

      - `type: "disabled"`

  - `created_at: string`

    Time the deployment was created.

    format: date-time

  - `description: string or null`

    Description of what the deployment does.

  - `environment_id: string`

    ID of the `environment` where sessions run.

  - `initial_events: array of BetaManagedAgentsDeploymentInitialEvent`

    Events sent to each session immediately after creation.

    - `BetaManagedAgentsDeploymentUserMessageEvent object`

      A user message sent to the session.

      - `type: "user.message"`

      - `content: array of BetaManagedAgentsTextBlock or BetaManagedAgentsImageBlock or BetaManagedAgentsDocumentBlock or BetaManagedAgentsRedactedBlock`

        Array of content blocks for the user message.

        - `BetaManagedAgentsTextBlock object`

          Regular text content.

          - `type: "text"`

          - `text: string`

            The text content.

            minLength: 1

        - `BetaManagedAgentsImageBlock object`

          Image content, specified directly as base64 data or referenced by URL or file ID.

          - `type: "image"`

          - `source: BetaManagedAgentsBase64ImageSource or BetaManagedAgentsURLImageSource or BetaManagedAgentsFileImageSource`

            The source of the image data.

            - `BetaManagedAgentsBase64ImageSource object`

              Base64-encoded image data.

              - `type: "base64"`

              - `data: string`

                Base64-encoded image data.

                minLength: 1

              - `media_type: string`

                MIME type of the image (e.g., "image/png", "image/jpeg", "image/gif", "image/webp").

                minLength: 1

            - `BetaManagedAgentsURLImageSource object`

              Image referenced by URL.

              - `type: "url"`

              - `url: string`

                URL of the image to fetch.

                minLength: 1

            - `BetaManagedAgentsFileImageSource object`

              Image referenced by file ID.

              - `type: "file"`

              - `file_id: string`

                ID of a previously uploaded file.

                minLength: 1

        - `BetaManagedAgentsDocumentBlock object`

          Document content, specified directly as base64 data or plain text, or referenced by URL or file ID.

          - `type: "document"`

          - `source: BetaManagedAgentsBase64DocumentSource or BetaManagedAgentsPlainTextDocumentSource or BetaManagedAgentsURLDocumentSource or BetaManagedAgentsFileDocumentSource`

            The source of the document data.

            - `BetaManagedAgentsBase64DocumentSource object`

              Base64-encoded document data.

              - `type: "base64"`

              - `data: string`

                Base64-encoded document data.

                minLength: 1

              - `media_type: string`

                MIME type of the document (e.g., "application/pdf").

                minLength: 1

            - `BetaManagedAgentsPlainTextDocumentSource object`

              Plain text document content.

              - `type: "text"`

              - `data: string`

                The plain text content.

                minLength: 1

              - `media_type: "text/plain"`

                MIME type of the text content. Must be "text/plain".

            - `BetaManagedAgentsURLDocumentSource object`

              Document referenced by URL.

              - `type: "url"`

              - `url: string`

                URL of the document to fetch.

                minLength: 1

            - `BetaManagedAgentsFileDocumentSource object`

              Document referenced by file ID.

              - `type: "file"`

              - `file_id: string`

                ID of a previously uploaded file.

                minLength: 1

          - `context: optional string or null`

            Additional context about the document for the model.

          - `title: optional string or null`

            The title of the document.

        - `BetaManagedAgentsRedactedBlock object`

          Placeholder for content withheld by Anthropic model policy.

          - `type: "redacted"`

    - `BetaManagedAgentsDeploymentUserDefineOutcomeEvent object`

      An outcome the agent should work toward. The agent begins work on receipt.

      - `type: "user.define_outcome"`

      - `description: string`

        What the agent should produce. This is the task specification.

      - `rubric: BetaManagedAgentsFileRubric or BetaManagedAgentsTextRubric`

        How to grade the outcome, provided as inline text or as a file reference.

        - `BetaManagedAgentsFileRubric object`

          Rubric referenced by a file uploaded via the Files API.

          - `type: "file"`

          - `file_id: string`

            ID of the rubric file.

        - `BetaManagedAgentsTextRubric object`

          Rubric content provided inline as text.

          - `type: "text"`

          - `content: string`

            Rubric content, as plain text or Markdown. The grader treats it as freeform text.

      - `max_iterations: optional number or null`

        Maximum number of evaluation and revision cycles before giving up. Defaults to 3; maximum 20.

        format: int32

    - `BetaManagedAgentsDeploymentSystemMessageEvent object`

      Privileged context for the accompanying turn and all subsequent turns, appended to the session's system context as a `role: "system"` turn rather than replacing the top-level system prompt.

      - `type: "system.message"`

      - `content: array of BetaManagedAgentsSystemContentBlock`

        System content blocks to append. Text-only.

        - `type: "text"`

        - `text: string`

          The text content.

          minLength: 1

  - `metadata: map[string]`

    Arbitrary key-value metadata. Maximum 16 pairs.

  - `name: string`

    Human-readable name.

  - `paused_reason: BetaManagedAgentsDeploymentPausedReason or null`

    Why the deployment is `paused`. Non-null exactly when `status` is `paused`; null otherwise.

    - `BetaManagedAgentsManualDeploymentPausedReason object`

      The caller invoked the pause endpoint on the deployment.

      - `type: "manual"`

    - `BetaManagedAgentsErrorDeploymentPausedReason object`

      A scheduled run failed with an error that automatically pauses the deployment.

      - `type: "error"`

      - `error: BetaManagedAgentsDeploymentPausedReasonErrorObject`

        The failed run's error.

        - `BetaManagedAgentsEnvironmentArchivedDeploymentPausedReasonErrorObject object`

          The deployment's environment was archived.

          - `type: "environment_archived_error"`

        - `BetaManagedAgentsAgentArchivedDeploymentPausedReasonErrorObject object`

          The deployment's agent was archived.

          - `type: "agent_archived_error"`

        - `BetaManagedAgentsEnvironmentNotFoundDeploymentPausedReasonErrorObject object`

          The deployment's environment no longer exists.

          - `type: "environment_not_found_error"`

        - `BetaManagedAgentsVaultNotFoundDeploymentPausedReasonErrorObject object`

          A vault referenced by the deployment no longer exists.

          - `type: "vault_not_found_error"`

        - `BetaManagedAgentsFileNotFoundDeploymentPausedReasonErrorObject object`

          A file resource referenced by the deployment no longer exists.

          - `type: "file_not_found_error"`

        - `BetaManagedAgentsSessionResourceNotFoundDeploymentPausedReasonErrorObject object`

          A referenced resource no longer exists and its kind was not reported.

          - `type: "session_resource_not_found_error"`

        - `BetaManagedAgentsWorkspaceArchivedDeploymentPausedReasonErrorObject object`

          The deployment's workspace was archived.

          - `type: "workspace_archived_error"`

        - `BetaManagedAgentsOrganizationDisabledDeploymentPausedReasonErrorObject object`

          The deployment's organization is disabled.

          - `type: "organization_disabled_error"`

        - `BetaManagedAgentsMemoryStoreArchivedDeploymentPausedReasonErrorObject object`

          A memory store referenced by the deployment is archived.

          - `type: "memory_store_archived_error"`

        - `BetaManagedAgentsSkillNotFoundDeploymentPausedReasonErrorObject object`

          A skill referenced by the deployment's agent no longer exists.

          - `type: "skill_not_found_error"`

        - `BetaManagedAgentsVaultArchivedDeploymentPausedReasonErrorObject object`

          A vault referenced by the deployment is archived.

          - `type: "vault_archived_error"`

        - `BetaManagedAgentsUnknownDeploymentPausedReasonErrorObject object`

          An unrecognized error auto-paused the deployment. A fallback variant; matches a run whose `error.type` is `unknown_error`.

          - `type: "unknown_error"`

        - `BetaManagedAgentsSelfHostedResourcesUnsupportedDeploymentPausedReasonErrorObject object`

          The deployment configures resources, but its environment is self-hosted and cannot mount them.

          - `type: "self_hosted_resources_unsupported_error"`

        - `BetaManagedAgentsMCPEgressBlockedDeploymentPausedReasonErrorObject object`

          An MCP server host used by the deployment's agent is blocked by the environment's network policy.

          - `type: "mcp_egress_blocked_error"`

  - `resources: array of BetaManagedAgentsSessionResourceConfig`

    Resources attached to sessions created from this deployment. Echoes the input minus write-only credentials.

    - `BetaManagedAgentsGitHubRepositoryResourceConfig object`

      A GitHub repository mounted into each session's container. The authorization token is write-only and never returned.

      - `type: "github_repository"`

      - `url: string`

        GitHub URL of the repository.

      - `checkout: optional BetaManagedAgentsBranchCheckout or BetaManagedAgentsCommitCheckout or null`

        Branch or commit to check out. Defaults to the repository's default branch.

        - `BetaManagedAgentsBranchCheckout object`

          - `type: "branch"`

          - `name: string`

            Branch name to check out.

            minLength: 1, maxLength: 255

        - `BetaManagedAgentsCommitCheckout object`

          - `type: "commit"`

          - `sha: string`

            Full commit SHA to check out.

            minLength: 7, maxLength: 64, pattern: ^[0-9a-fA-F]+$

      - `mount_path: optional string or null`

        Mount path in the container. Defaults to `/workspace/<repo-name>`.

    - `BetaManagedAgentsFileResourceConfig object`

      A file mounted into each session's container.

      - `type: "file"`

      - `file_id: string`

        ID of a previously uploaded file.

      - `mount_path: optional string or null`

        Mount path in the container. Defaults to `/mnt/session/uploads/<file_id>`.

    - `BetaManagedAgentsMemoryStoreResourceConfig object`

      A memory store attached to each session created from this deployment.

      - `type: "memory_store"`

      - `memory_store_id: string`

        The memory store ID (`memstore_...`). Must belong to the caller's organization and workspace.

      - `access: optional "read_write" or "read_only" or null`

        Access mode for the mounted store. Defaults to `read_write`. `read_only` mounts the store as a read-only filesystem.

        - `"read_write"`

        - `"read_only"`

      - `instructions: optional string or null`

        Per-attachment guidance for the agent on how to use this store. Rendered into the memory section of the system prompt. Maximum 4096 characters.

  - `schedule: BetaManagedAgentsSchedule or null`

    Recurring cron schedule. When present, the deployment runs on this schedule; null means it runs only manually. The cron variant includes computed timestamps (upcoming run times and last run time).

    - `type: "cron"`

    - `expression: string`

      5-field POSIX cron expression: minute hour day-of-month month day-of-week (e.g., "0 9 * * 1-5" for weekdays at 9am). Day-of-week is 0-7 where 0 and 7 both mean Sunday. Extended cron syntax - seconds or year fields, and the special characters L, W, #, and ? - is not supported, nor are predefined shortcuts (@daily).

      minLength: 1, maxLength: 256

    - `timezone: string`

      IANA timezone identifier (e.g., "America/Los_Angeles", "UTC").

      minLength: 1

    - `last_run_at: optional string or null`

      Time the most recent scheduled run actually started. Null until one completes; preserved after the deployment is archived. Manual runs do not update this.

      format: date-time

    - `upcoming_runs_at: optional array of string`

      Up to 5 timestamps of upcoming cron occurrences. Non-empty for active and paused deployments (for a paused deployment, it shows when the schedule would run if unpaused); empty once the deployment is archived (`archived_at` set). Each run is offset by a small per-schedule jitter, so it starts at or shortly after its listed time.

  - `status: BetaManagedAgentsDeploymentStatus`

    Computed status of the deployment: `active` or `paused`. Archived deployments report `active` with `archived_at` set.

    - `"active"`

      The deployment is active and can run sessions. Archived deployments also report this status; check `archived_at` to distinguish them.

    - `"paused"`

      The deployment is paused. Autonomous triggers are suppressed; manual runs are still permitted.

  - `updated_at: string`

    Time the deployment was last updated.

    format: date-time

  - `vault_ids: array of string`

    Vault IDs supplying stored credentials for sessions created from this deployment.

  - `budget: optional BetaManagedAgentsBudgetLimit or null`

    Spend ceiling applied to each session created from this deployment. Absent when no budget is set.

    - `type: "limit"`

    - `max_list_cost: BetaMonetaryAmount`

      Maximum list cost the session may accrue. List price is used regardless of any negotiated discount, so the cap takes effect at or before the point where the actual charge reaches this amount.

      - `amount: string`

        Amount in minor units of the currency, as an integer decimal string with no leading zeros: "2500" is $25.00 and "50" is fifty cents. The value is a string rather than a number so that no floating-point rounding is ever applied.

        maxLength: 19, pattern: ^(0|[1-9]\d*)$

      - `currency: BetaCurrency`

        Uppercase ISO-4217 currency code. `USD` is the only currency currently supported; the accepted set is closed and grows only when a new currency is priced.
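
Because archived deployments report `status: "active"`, `status` alone does not describe a deployment's state. A minimal sketch of combining `status`, `archived_at`, and `paused_reason.type` follows. The function name `deployment_state` and its output labels are hypothetical, and it assumes JSON null values are passed in as the literal string `null` (the form `jq -r` prints).

```bash
# Hypothetical helper (not part of the API): summarize a deployment's state.
# $1: status, $2: archived_at, $3: paused_reason.type
# Assumption: JSON null arrives as the literal string "null".
deployment_state() {
  local status="$1" archived_at="$2" reason_type="$3"

  if [ "$archived_at" != "null" ]; then
    # Checked first: archived deployments still report status "active".
    echo "archived"
  elif [ "$status" = "paused" ]; then
    # paused_reason is non-null here; its type is "manual" or "error".
    echo "paused:$reason_type"
  else
    echo "active"
  fi
}

deployment_state paused null manual                # prints "paused:manual"
deployment_state active 2026-03-20T00:00:00Z null  # prints "archived"
```

Distinguishing `manual` from `error` lets a caller tell a pause requested through this endpoint from an automatic pause after a failed scheduled run.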

## Example

```bash
curl "https://api.anthropic.com/v1/deployments/$DEPLOYMENT_ID/pause" \
    -X POST \
    -H 'Content-Length: 0' \
    -H 'anthropic-version: 2026-10-21' \
    -H 'anthropic-beta: managed-agents-2026-04-01' \
    -H "Authorization: Bearer $ANTHROPIC_API_KEY"
```

### Response (200)

```json
{
  "id": "depl_011CZkZcDH3vPqd7xnEfwTai",
  "agent": {
    "id": "agent_011CZkYpogX7uDKUyvBTophP",
    "type": "agent",
    "version": 1
  },
  "archived_at": null,
  "async_tools": {
    "type": "disabled"
  },
  "created_at": "2026-03-15T10:00:00Z",
  "description": "Compiles yesterday's orders into a report every weekday morning.",
  "environment_id": "env_011CZkZ9X2dpNyB7HsEFoRfW",
  "initial_events": [
    {
      "content": [
        {
          "text": "Compile yesterday's orders into report.md.",
          "type": "text"
        }
      ],
      "type": "user.message"
    }
  ],
  "metadata": {},
  "name": "Daily order report",
  "paused_reason": null,
  "resources": [],
  "schedule": {
    "expression": "0 9 * * 1-5",
    "timezone": "America/Los_Angeles",
    "type": "cron",
    "last_run_at": "2026-03-16T16:00:09Z",
    "upcoming_runs_at": [
      "2026-03-17T16:00:00Z",
      "2026-03-18T16:00:00Z"
    ]
  },
  "status": "active",
  "type": "deployment",
  "updated_at": "2026-03-15T10:00:00Z",
  "vault_ids": [
    "vlt_011CZkZDLs7fYzm1hXNPeRjv"
  ],
  "budget": {
    "max_list_cost": {
      "amount": "2500",
      "currency": "USD"
    },
    "type": "limit"
  }
}
```
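
The `budget.max_list_cost.amount` value in this response is a string of minor units, so `"2500"` means $25.00. One way to format it for display is sketched here, assuming `USD` with two minor digits; `format_usd` is a hypothetical helper name.

```bash
# Hypothetical helper (not part of the API): format USD minor units as dollars.
# Assumption: the currency is USD, so the last two digits are cents.
format_usd() {
  local amount="$1" dollars cents

  # Mirror the documented pattern: digits only, no leading zeros.
  case "$amount" in
    '' | *[!0-9]* | 0?*) echo "invalid amount: $amount" >&2; return 1 ;;
  esac

  # Mirror the documented maxLength of 19.
  if [ "${#amount}" -gt 19 ]; then
    echo "amount too long: $amount" >&2
    return 1
  fi

  # Left-pad to three digits so there is always a dollar digit.
  while [ "${#amount}" -lt 3 ]; do amount="0$amount"; done

  dollars="${amount%??}"        # everything except the last two digits
  cents="${amount#"$dollars"}"  # the last two digits
  printf '$%s.%s\n' "$dollars" "$cents"
}

format_usd 2500  # prints "$25.00"
format_usd 50    # prints "$0.50"
```

Slicing the string avoids arithmetic altogether, which matters because a 19-digit amount can exceed the range of a signed 64-bit integer.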

## Example (Claude Platform on AWS)

```bash
curl "https://aws-external-anthropic.$AWS_REGION.api.aws/v1/deployments/$DEPLOYMENT_ID/pause" \
    -X POST \
    -H 'anthropic-version: 2026-10-21' \
    -H 'anthropic-beta: managed-agents-2026-04-01' \
    --aws-sigv4 "aws:amz:$AWS_REGION:aws-external-anthropic" \
    --user "$AWS_ACCESS_KEY_ID:$AWS_SECRET_ACCESS_KEY" \
    -H "x-amz-security-token: $AWS_SESSION_TOKEN" \
    -H "anthropic-workspace-id: $ANTHROPIC_AWS_WORKSPACE_ID"
```

## Example (Google Cloud, Anthropic managed)

```bash
curl "https://claude.googleapis.com/v1/projects/$ANTHROPIC_GOOGLE_CLOUD_PROJECT/locations/global/workspaces/$ANTHROPIC_GOOGLE_CLOUD_WORKSPACE_ID/invoke/v1/deployments/$DEPLOYMENT_ID/pause" \
    -X POST \
    -H 'Content-Length: 0' \
    -H 'anthropic-version: 2026-10-21' \
    -H 'anthropic-beta: managed-agents-2026-04-01' \
    -H "Authorization: Bearer $(gcloud auth application-default print-access-token)"
```
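
The three request examples share the same endpoint path but use different base URLs. A minimal sketch of selecting the URL per platform follows; `pause_url` and the labels `anthropic`, `aws`, and `gcp` are hypothetical, the URLs and environment variables come from the examples above, and each platform's authentication still has to be supplied separately.

```bash
# Hypothetical helper (not part of the API): print the pause URL for a platform.
# $1: platform label (hypothetical: anthropic, aws, gcp), $2: deployment ID
pause_url() {
  local base
  case "$1" in
    anthropic) base="https://api.anthropic.com" ;;
    aws) base="https://aws-external-anthropic.${AWS_REGION}.api.aws" ;;
    gcp) base="https://claude.googleapis.com/v1/projects/${ANTHROPIC_GOOGLE_CLOUD_PROJECT}/locations/global/workspaces/${ANTHROPIC_GOOGLE_CLOUD_WORKSPACE_ID}/invoke" ;;
    *) echo "unknown platform: $1" >&2; return 1 ;;
  esac

  # The endpoint path is identical on every platform.
  printf '%s/v1/deployments/%s/pause\n' "$base" "$2"
}

pause_url anthropic depl_011CZkZcDH3vPqd7xnEfwTai
```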