---
title: Permissions
url: https://platform.claude.com/docs/en/api/beta/organization/rbac_roles/permissions
---

# Permissions

## List RBAC Role Permissions

**GET** `/v1/organizations/rbac_roles/{rbac_role_id}/permissions`

List the permissions an RBAC Role grants.

The RBAC Roles API is available to Claude Enterprise organizations only.

### Path parameters

- `rbac_role_id: string`

  ID of the RBAC Role.

### Query parameters

- `limit: optional number`

  Number of items to return per page.

  Defaults to `20`. Ranges from `1` to `1000`.

  default: 20, minimum: 1, maximum: 1000

- `page: optional string`

  Optionally set to the `next_page` token from the previous response.
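
A minimal sketch of how the path and query parameters combine into a request URL, with the documented default and bounds for `limit` checked client-side. The helper `permissions_url` and the role ID `role_example` are hypothetical, and the sketch uses `jq` to URL-encode the `page` token.

```bash
# Hypothetical helper: print the request URL for one page.
# Usage: permissions_url ROLE_ID [LIMIT] [PAGE]
permissions_url() {
  role_id=$1
  limit=${2:-20} # documented default
  page=${3:-}

  # Reject anything that is not a non-negative integer.
  case $limit in
    *[!0-9]*) echo "limit must be an integer" >&2; return 1 ;;
  esac
  # Enforce the documented range of 1 to 1000.
  if [ "$limit" -lt 1 ] || [ "$limit" -gt 1000 ]; then
    echo "limit must be between 1 and 1000" >&2
    return 1
  fi

  url="https://api.anthropic.com/v1/organizations/rbac_roles/${role_id}/permissions?limit=${limit}"
  # The token is opaque, so it is URL-encoded before it is appended.
  if [ -n "$page" ]; then
    url="${url}&page=$(jq -rn --arg v "$page" '$v | @uri')"
  fi
  printf '%s\n' "$url"
}

permissions_url role_example 100 # role_example is a placeholder ID
```

Because the token is opaque, the helper URL-encodes it; passing it through `curl --get --data-urlencode` also encodes it when sending the request.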

### Headers

- `"anthropic-version": optional string`

  The version of the Claude API you want to use.

  See [versioning and version history](https://platform.claude.com/docs/en/api/versioning?sdk=http) for details.

### Returns

- `data: array of BetaRBACRolePermission`

  - `type: "rbac_role_permission"`

    Object type.

    For RBAC Role Permissions, this is always `"rbac_role_permission"`.

    default: rbac_role_permission

  - `action: string`

    Action the permission grants on the resource.

    The set of valid actions depends on the resource type.

    An `organization` grant carries a product-feature entitlement (for example
    `chat`), an admin-panel permission entitlement (`permission_*`), or one of
    two blanket capability-access modes. `capability_access_all` grants every
    product-feature entitlement except `inference_hooks_inspection`, which a
    role holds only through its own row. `capability_access_all_ga` grants the
    subset of those entitlements for stable features, as that subset stands at
    permission-check time. Neither mode grants model-access entitlements.

    A consumer enumerating a role's per-feature grants should treat a blanket
    row as granting every product-feature entitlement it covers; otherwise it
    will under-report the role's effective access.

    A `connector_tool` grant carries a tool-access action (`use` or
    `always_allow`). A `connector_scope` grant carries the scope action `grant`,
    meaning the role may receive the named OAuth scope when tokens are minted
    for the connector. `connector` and `all_connectors` grants carry a
    tool-access action, the scope action, or an authentication-method action
    (`interactive` or `managed`).

  - `resource: BetaRBACOrganizationPermissionResource or BetaRBACConnectorToolPermissionResource or BetaRBACConnectorScopePermissionResource or 2 more`

    What the permission applies to.

    A tagged union: `type` names the kind of resource and determines which
    identifier fields are present.

    - `BetaRBACOrganizationPermissionResource object`

      - `type: "organization"`

        Kind of resource the permission applies to.

        default: organization

      - `organization_id: string`

        UUID of the organization the permission applies to.

    - `BetaRBACConnectorToolPermissionResource object`

      - `type: "connector_tool"`

        Kind of resource the permission applies to.

        default: connector_tool

      - `connector_id: string`

        ID of the connector the permission applies to.

      - `tool_name: string`

        Published name of the connector tool the permission applies to.

        When the published name contains characters outside `[a-zA-Z0-9_-]` (or
        collides with a reserved form), the server encodes it into a stable
        `{prefix}_{32-hex}` form: a shortened, readable prefix of the name plus
        a hash. The published name cannot be recovered from the encoded form.

    - `BetaRBACConnectorScopePermissionResource object`

      - `type: "connector_scope"`

        Kind of resource the permission applies to.

        default: connector_scope

      - `connector_id: string`

        ID of the connector the permission applies to.

      - `scope: string`

        OAuth scope the permission names. The role may receive this scope when
        tokens are minted for the connector.

        Subject to the same encoding rule as `tool_name`: a scope containing
        characters outside `[a-zA-Z0-9_-]` (or colliding with a reserved form)
        appears server-encoded in a stable `{prefix}_{32-hex}` form. OAuth
        scopes routinely contain `:` and `/`, so most appear encoded.

    - `BetaRBACConnectorPermissionResource object`

      - `type: "connector"`

        Kind of resource the permission applies to.

        default: connector

      - `connector_id: string`

        ID of the connector the permission applies to.

    - `BetaRBACAllConnectorsPermissionResource object`

      - `type: "all_connectors"`

        Kind of resource the permission applies to.

        default: all_connectors

- `has_more: boolean`

  Indicates whether there are more results beyond this page.

- `next_page: string or null`

  Opaque cursor for the next page. Pass as the `page` parameter on the next
  request.
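
Blanket `action` values must be expanded before a role's per-feature access can be reported. The following is a minimal sketch, assuming you maintain your own catalog of product-feature entitlements. The `effective_features` helper, the two catalog variables, `feature_a`, `feature_b`, and `permission_example` are hypothetical.

```bash
# Hypothetical catalogs: supply the real lists yourself.
ALL_FEATURES='chat feature_a feature_b inference_hooks_inspection'
GA_FEATURES='feature_a' # placeholder stable subset

# Print each given feature, skipping the one that blanket modes never grant.
expand_blanket() {
  for feature in "$@"; do
    if [ "$feature" != inference_hooks_inspection ]; then
      printf '%s\n' "$feature"
    fi
  done
}

# Read the actions of a role's `organization` rows (one per line) and print
# the sorted, de-duplicated product features they grant.
effective_features() {
  while IFS= read -r action; do
    case $action in
      # The catalogs are left unquoted so they split into separate words.
      capability_access_all) expand_blanket $ALL_FEATURES ;;
      capability_access_all_ga) expand_blanket $GA_FEATURES ;;
      *)
        # Keep an explicit row only if it names a known product feature.
        case " $ALL_FEATURES " in
          *" $action "*) printf '%s\n' "$action" ;;
        esac
        ;;
    esac
  done | sort -u
}

printf '%s\n' capability_access_all_ga inference_hooks_inspection permission_example |
  effective_features
```

Since the stable subset is evaluated at permission-check time, a locally cached `GA_FEATURES` list can drift from what the server enforces.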

### Errors

Any method can also return the general [HTTP errors](https://platform.claude.com/docs/en/api/errors?sdk=http).

Each code below is the value of `error.details.error_code` in the response body.

- `organization_type_not_supported` (HTTP status 400)

  The endpoint does not support the organization's type. Each endpoint's description says which organization types it supports.

- `parent_organization_required` (HTTP status 400)

  The endpoint serves only organizations that belong to a parent organization, and this organization belongs to none.

- `rbac_role_not_found` (HTTP status 404)

  No RBAC Role with this ID was found.
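
Two of these codes share HTTP status 400, so a client needs `error.details.error_code` to tell them apart. A minimal sketch follows; `explain_error` is a hypothetical helper, the sample body is abbreviated to the one documented field, and the text match assumes `error_code` appears only once in the body.

```bash
# Hypothetical helper: read an error body on stdin and print a short hint.
explain_error() {
  # Join the body onto one line, then pull out the error_code string.
  # Assumption: "error_code" occurs once; a JSON parser is more robust.
  code=$({ tr -d '\n'; echo; } |
    sed -n 's/.*"error_code":[[:space:]]*"\([^"]*\)".*/\1/p')
  case $code in
    organization_type_not_supported) echo "unsupported organization type" ;;
    parent_organization_required) echo "organization has no parent organization" ;;
    rbac_role_not_found) echo "no RBAC Role with this ID" ;;
    *) echo "general HTTP error" ;;
  esac
}

# Abbreviated sample body; real responses may carry more fields.
echo '{"error": {"details": {"error_code": "rbac_role_not_found"}}}' | explain_error
```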

### Example

```bash
curl "https://api.anthropic.com/v1/organizations/rbac_roles/$RBAC_ROLE_ID/permissions" \
    -H 'anthropic-version: 2026-10-21' \
    -H "Authorization: Bearer $ANTHROPIC_API_KEY"
```

#### Response (200)

```json
{
  "data": [
    {
      "action": "use",
      "resource": {
        "organization_id": "3c4f5e6d-7a8b-49c0-9d1e-2f3a4b5c6d7e",
        "type": "organization"
      },
      "type": "rbac_role_permission"
    }
  ],
  "has_more": true,
  "next_page": "eyJjdXJzb3IiOiAicmJhY19yb2xlXzAxIn0"
}
```
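
When `has_more` is `true`, the `next_page` value is sent back as `page` to fetch the rest. A minimal sketch of that loop, reusing the headers from the example request; `fetch_page` and `list_all_permissions` are hypothetical names, and the text matching assumes `has_more` and `next_page` each appear once per response.

```bash
# Hypothetical helper: fetch one page. $1 is the cursor (empty for page one).
fetch_page() {
  if [ -n "$1" ]; then
    set -- --data-urlencode "page=$1"
  else
    set --
  fi
  curl --silent --show-error --fail --get \
    "https://api.anthropic.com/v1/organizations/rbac_roles/$RBAC_ROLE_ID/permissions" \
    -H 'anthropic-version: 2026-10-21' \
    -H "Authorization: Bearer $ANTHROPIC_API_KEY" \
    --data-urlencode 'limit=1000' "$@"
}

# Hypothetical helper: print every page's JSON body, one page per line.
list_all_permissions() {
  cursor=''
  while :; do
    body=$(fetch_page "$cursor") || return 1
    body=$(printf '%s' "$body" | tr -d '\n')
    printf '%s\n' "$body"

    # Stop once the server reports no further results.
    printf '%s\n' "$body" | grep -q '"has_more":[[:space:]]*true' || break
    # Assumption: "next_page" occurs once; null yields an empty cursor.
    cursor=$(printf '%s\n' "$body" |
      sed -n 's/.*"next_page":[[:space:]]*"\([^"]*\)".*/\1/p')
    [ -n "$cursor" ] || break
  done
}
```

With `RBAC_ROLE_ID` and `ANTHROPIC_API_KEY` set, run `list_all_permissions > pages.jsonl`. Stopping on an empty cursor as well as on `has_more` keeps the loop from refetching the first page forever.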

## Domain types

### Beta RBAC All Connectors Permission Resource

- `BetaRBACAllConnectorsPermissionResource object`

  - `type: "all_connectors"`

    Kind of resource the permission applies to.

    default: all_connectors

### Beta RBAC Connector Permission Resource

- `BetaRBACConnectorPermissionResource object`

  - `type: "connector"`

    Kind of resource the permission applies to.

    default: connector

  - `connector_id: string`

    ID of the connector the permission applies to.

### Beta RBAC Connector Scope Permission Resource

- `BetaRBACConnectorScopePermissionResource object`

  - `type: "connector_scope"`

    Kind of resource the permission applies to.

    default: connector_scope

  - `connector_id: string`

    ID of the connector the permission applies to.

  - `scope: string`

    OAuth scope the permission names. The role may receive this scope when
    tokens are minted for the connector.

    Subject to the same encoding rule as `tool_name`: a scope containing
    characters outside `[a-zA-Z0-9_-]` (or colliding with a reserved form)
    appears server-encoded in a stable `{prefix}_{32-hex}` form. OAuth
    scopes routinely contain `:` and `/`, so most appear encoded.
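
Before comparing a known scope with a returned `scope` value, it helps to know whether a literal match is possible. A minimal sketch of the character-set half of the rule; `has_unsafe_chars` and the sample scopes are hypothetical, and reserved forms are not checked because they are not listed here.

```bash
# Hypothetical helper: succeed if $1 has a character outside [a-zA-Z0-9_-].
# It does not detect collisions with reserved forms.
has_unsafe_chars() {
  printf '%s\n' "$1" | LC_ALL=C grep -q '[^a-zA-Z0-9_-]'
}

# Placeholder scopes for illustration.
for scope in read_only read:files https://example.com/auth/read; do
  if has_unsafe_chars "$scope"; then
    echo "$scope: returned encoded"
  else
    echo "$scope: literal unless it collides with a reserved form"
  fi
done
```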

### Beta RBAC Connector Tool Permission Resource

- `BetaRBACConnectorToolPermissionResource object`

  - `type: "connector_tool"`

    Kind of resource the permission applies to.

    default: connector_tool

  - `connector_id: string`

    ID of the connector the permission applies to.

  - `tool_name: string`

    Published name of the connector tool the permission applies to.

    When the published name contains characters outside `[a-zA-Z0-9_-]` (or
    collides with a reserved form), the server encodes it into a stable
    `{prefix}_{32-hex}` form: a shortened, readable prefix of the name plus
    a hash. The published name cannot be recovered from the encoded form.
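
An encoded name cannot be decoded, but its shape can be recognized, for example to flag it in a report. A minimal sketch, accepting either hex case; `looks_encoded` and the sample names are hypothetical.

```bash
# Hypothetical helper: succeed if $1 matches the {prefix}_{32-hex} shape.
looks_encoded() {
  printf '%s\n' "$1" | LC_ALL=C grep -Eq '_[0-9a-fA-F]{32}$'
}

# Placeholder names; the hash is made up.
for name in search_files search_0123456789abcdef0123456789abcdef; do
  if looks_encoded "$name"; then
    echo "$name: likely encoded"
  else
    echo "$name: published name"
  fi
done
```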

### Beta RBAC Organization Permission Resource

- `BetaRBACOrganizationPermissionResource object`

  - `type: "organization"`

    Kind of resource the permission applies to.

    default: organization

  - `organization_id: string`

    UUID of the organization the permission applies to.

### Beta RBAC Role Permission

- `BetaRBACRolePermission object`

  - `type: "rbac_role_permission"`

    Object type.

    For RBAC Role Permissions, this is always `"rbac_role_permission"`.

    default: rbac_role_permission

  - `action: string`

    Action the permission grants on the resource.

    The set of valid actions depends on the resource type.

    An `organization` grant carries a product-feature entitlement (for example
    `chat`), an admin-panel permission entitlement (`permission_*`), or one of
    two blanket capability-access modes. `capability_access_all` grants every
    product-feature entitlement except `inference_hooks_inspection`, which a
    role holds only through its own row. `capability_access_all_ga` grants the
    subset of those entitlements for stable features, as that subset stands at
    permission-check time. Neither mode grants model-access entitlements.

    A consumer enumerating a role's per-feature grants should treat a blanket
    row as granting every product-feature entitlement it covers; otherwise it
    will under-report the role's effective access.

    A `connector_tool` grant carries a tool-access action (`use` or
    `always_allow`). A `connector_scope` grant carries the scope action `grant`,
    meaning the role may receive the named OAuth scope when tokens are minted
    for the connector. `connector` and `all_connectors` grants carry a
    tool-access action, the scope action, or an authentication-method action
    (`interactive` or `managed`).

  - `resource: BetaRBACOrganizationPermissionResource or BetaRBACConnectorToolPermissionResource or BetaRBACConnectorScopePermissionResource or 2 more`

    What the permission applies to.

    A tagged union: `type` names the kind of resource and determines which
    identifier fields are present.

    - `BetaRBACOrganizationPermissionResource object`

      - `type: "organization"`

        Kind of resource the permission applies to.

        default: organization

      - `organization_id: string`

        UUID of the organization the permission applies to.

    - `BetaRBACConnectorToolPermissionResource object`

      - `type: "connector_tool"`

        Kind of resource the permission applies to.

        default: connector_tool

      - `connector_id: string`

        ID of the connector the permission applies to.

      - `tool_name: string`

        Published name of the connector tool the permission applies to.

        When the published name contains characters outside `[a-zA-Z0-9_-]` (or
        collides with a reserved form), the server encodes it into a stable
        `{prefix}_{32-hex}` form: a shortened, readable prefix of the name plus
        a hash. The published name cannot be recovered from the encoded form.

    - `BetaRBACConnectorScopePermissionResource object`

      - `type: "connector_scope"`

        Kind of resource the permission applies to.

        default: connector_scope

      - `connector_id: string`

        ID of the connector the permission applies to.

      - `scope: string`

        OAuth scope the permission names. The role may receive this scope when
        tokens are minted for the connector.

        Subject to the same encoding rule as `tool_name`: a scope containing
        characters outside `[a-zA-Z0-9_-]` (or colliding with a reserved form)
        appears server-encoded in a stable `{prefix}_{32-hex}` form. OAuth
        scopes routinely contain `:` and `/`, so most appear encoded.

    - `BetaRBACConnectorPermissionResource object`

      - `type: "connector"`

        Kind of resource the permission applies to.

        default: connector

      - `connector_id: string`

        ID of the connector the permission applies to.

    - `BetaRBACAllConnectorsPermissionResource object`

      - `type: "all_connectors"`

        Kind of resource the permission applies to.

        default: all_connectors
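
An `action` is only meaningful together with `resource.type`. The pairings described above can be sketched as a lookup; `action_kind` and its output labels are hypothetical, and the sketch assumes any other `organization` action is a product-feature entitlement.

```bash
# Hypothetical helper: classify a permission row.
# Usage: action_kind RESOURCE_TYPE ACTION
action_kind() {
  case "$1:$2" in
    organization:capability_access_all | organization:capability_access_all_ga)
      echo capability-access ;;
    organization:permission_*)
      echo admin-panel ;;
    # Assumption: remaining organization actions are product features.
    organization:*)
      echo product-feature ;;
    connector_tool:use | connector_tool:always_allow | \
    connector:use | connector:always_allow | \
    all_connectors:use | all_connectors:always_allow)
      echo tool-access ;;
    connector_scope:grant | connector:grant | all_connectors:grant)
      echo scope ;;
    connector:interactive | connector:managed | \
    all_connectors:interactive | all_connectors:managed)
      echo authentication-method ;;
    # Undocumented pairings are reported rather than rejected.
    *)
      echo unknown ;;
  esac
}

action_kind connector_tool always_allow # prints tool-access
```

Returning `unknown` instead of failing lets a consumer keep working if it meets a pairing it does not recognize.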