---
title: Plugin Marketplaces
url: https://platform.claude.com/docs/en/api/beta/organization/plugin_marketplaces
---

# Plugin Marketplaces

## List Plugin Marketplaces

**GET** `/v1/organizations/plugin_marketplaces`

List the plugin marketplaces that hold Plugins, newest first: both the organization's
own marketplaces and its members' personal ones.

Plugin marketplaces are created, connected to a repository, and deleted in
claude.ai, not through this API. The organization's library marketplace (the
organization-owned `manual` marketplace that uploads go to when no marketplace is
named) is created the first time something is put in it and is listed from then on.

**Accepted credentials:** an Admin API key with the `read:plugins` or `read:org_audit` scope, or a Compliance Access Key with the `read:compliance_org_data` scope. The `read:compliance_org_data` scope is accepted only while the Compliance API is enabled.

**Rate limit:** 300 requests per minute for the organization the key was created in (the parent organization, if the key has no organization of its own), shared by all Plugins API `GET` and validation requests.

The `anthropic-beta: ce-plugins-2026-09-01` header is accepted but not required. A request without it must send `anthropic-version`. The Plugins API is available to Claude Enterprise organizations only. It is not available to Claude Platform (Claude Console) organizations, or to organizations with HIPAA readiness enabled.

### Query parameters

- `limit: optional number`

  Number of items to return per page.

  Defaults to `20`. Ranges from `1` to `1000`.

  default: 20, minimum: 1, maximum: 1000

- `organization_id: optional string`

  A child organization to read instead of the organization the key was created in, given as the organization's UUID or its `org_`-prefixed ID. This applies to a `read:org_audit` or `read:compliance_org_data` key created for all of a parent organization's linked organizations. A value in neither form returns a 400; an organization that is not a child of the key's parent, or where the Plugins API is not available, returns a 404. Any other key may pass only its own organization's ID here; another organization returns a 404. A key with no organization of its own must always pass `organization_id`.

- `owner_type: optional BetaPluginOwnerType`

  Filter by owner: `organization` for the organization's plugin marketplaces, `user` for members' personal plugin marketplaces.

  - `"organization"`

  - `"user"`

- `page: optional string`

  Optionally set to the `next_page` token from the previous response.

  maxLength: 2048

- `source: optional BetaPluginMarketplaceSource`

  Return only plugin marketplaces with this `source`: `manual` for those whose Plugins are uploaded; `github`, `gitlab`, or `public_git` for those synchronized from a Git repository. `directory` (Anthropic's catalog) is never listed here.

  - `"directory"`

  - `"github"`

  - `"gitlab"`

  - `"manual"`

  - `"public_git"`
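
As a minimal sketch of combining these parameters, the function below lists organization-owned marketplaces with a given `source`. The function name and the `limit` of 100 are illustrative, and it assumes that `owner_type` and `source` narrow the results together when both are sent.

```bash
# Hypothetical helper: list organization-owned marketplaces with one source.
# Assumption: owner_type and source are applied together as filters.
# -G makes curl send the --data-urlencode pairs as query parameters on a GET.
list_org_marketplaces_by_source() {
  curl -sS -G https://api.anthropic.com/v1/organizations/plugin_marketplaces \
      --data-urlencode 'owner_type=organization' \
      --data-urlencode "source=$1" \
      --data-urlencode 'limit=100' \
      -H 'anthropic-version: 2026-10-21' \
      -H "Authorization: Bearer $ANTHROPIC_API_KEY"
}
```

For example, `list_org_marketplaces_by_source github` requests the first page of GitHub-synchronized marketplaces.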

### Headers

- `"anthropic-version": optional string`

  The version of the Claude API you want to use.

  Read more about versioning and our version history [here](https://platform.claude.com/docs/en/api/versioning?sdk=http).

- `"anthropic-beta": optional array of AnthropicBeta`

  Optional header to specify the beta version(s) you want to use.

  - `string`

  - `"computer-use-2024-10-22"`

  - `"computer-use-2025-01-24"`

  - `"output-128k-2025-02-19"`

  - `"mcp-client-2025-04-04"`

  - `"mcp-client-2025-11-20"`

  - `"dev-full-thinking-2025-05-14"`

  - `"interleaved-thinking-2025-05-14"`

  - `"code-execution-2025-05-22"`

  - `"context-1m-2025-08-07"`

  - `"context-management-2025-06-27"`

  - `"model-context-window-exceeded-2025-08-26"`

  - `"fast-mode-2026-02-01"`

  - `"output-300k-2026-03-24"`

  - `"user-profiles-2026-03-24"`

  - `"user-profiles-2026-08-18"`

  - `"user-profiles-2026-09-04"`

  - `"advisor-tool-2026-03-01"`

  - `"managed-agents-2026-04-01"`

  - `"dreaming-2026-04-21"`

  - `"thinking-token-count-2026-05-13"`

  - `"server-side-fallback-2026-06-01"`

  - `"server-side-fallback-2026-07-01"`

  - `"fallback-credit-2026-06-01"`

  - `"fallback-credit-2026-07-01"`

  - `"agent-memory-2026-07-22"`

  - `"mid-conversation-tool-changes-2026-07-01"`

  - `"compact-2026-01-12"`

  - `"computer-use-2025-11-24"`

  - `"mcp-tunnels-2026-06-22"`

  - `"structured-outputs-2025-11-13"`

  - `"task-budgets-2026-03-13"`

  - `"thinking-display-updates-2026-08-18"`

  - `"mid-conversation-output-config-2026-07-01"`

  - `"thinking-binding-controls-2026-08-01"`

  - `"mid-conversation-system-clear-at-2026-08-21"`

  - `"compact-2026-09-04"`

  - `"inline-tools-2026-09-15"`

  - `"mcp-client-2026-09-15"`

  - `"ce-plugins-2026-09-01"`

  - `"spend-limit-reads-2026-09-26"`

  - `"telemetry-destinations-2026-08-11"`

  - `"webhooks-2026-10-07"`

  - `"admin-user-sign-out-2026-10-08"`

  - `"message-threads-2026-08-12"`

  - `"analytics-usage-cost-2026-08-24"`

  - `"experimental-claude-tag-2026-10-21"`

  - `"admin-ip-allowlist-2026-10-22"`

  - `"ce-claude-code-managed-settings-2026-10-06"`

  - `"ce-connectors-2026-09-16"`

  - `"ce-project-tags-2026-10-09"`

  - `"efs-2026-10-01"`

  - `"google-managed-data-controls-2026-09-01"`

  - `"mcp-client-2026-11-21"`

  - `"platform-efs-attestation-2026-11-05"`

  - `"resumption-2026-10-08"`

  - `"thinking-display-titles-2026-12-01"`

  - `"user-profiles-billing-2026-10-01"`

### Returns

- `data: array of BetaPluginMarketplace`

  - `type: "plugin_marketplace"`

    Always `plugin_marketplace`.

    default: plugin_marketplace

  - `id: string`

    The plugin marketplace's ID, prefixed `marketplace_`.

  - `created_at: string`

    RFC 3339. When the plugin marketplace was created.

    format: date-time

  - `default_installation_preference: BetaPluginInstallationPreference or null`

    For an organization plugin marketplace, the organization-wide installation setting applied to every Plugin in it that has no setting of its own. Null for a member's personal plugin marketplace. One of `required`, `auto_install`, `available`, `not_available`; a value this API does not yet name is returned as stored.

    - `"auto_install"`

    - `"available"`

    - `"not_available"`

    - `"required"`

  - `last_sync_ended_at: string or null`

    RFC 3339. When the most recently finished synchronization attempt ended, whatever its outcome. For a repository plugin marketplace on which no synchronization has run yet, the time it was created. Null for a plugin marketplace that is not synchronized from a repository.

    format: date-time

  - `last_sync_read_sha: string or null`

    The commit read by the last synchronization attempt that reached the repository, whether or not its content was then accepted (see `sync_status`); an attempt that ends in `failed_auth` or `failed_transient` leaves it unchanged. Null until an attempt has first read the repository, and for a plugin marketplace that is not synchronized from a repository.

  - `name: string`

    Fixed for the plugin marketplace's lifetime.

  - `owner: BetaPluginOwner`

    The organization, or the member whose personal plugin marketplace it is.

    - `BetaPluginOwnerOrganization object`

      - `type: "organization"`

        The Plugin lives in a plugin marketplace the organization owns.

        default: organization

    - `BetaPluginOwnerUser object`

      - `type: "user"`

        The Plugin lives in one member's personal plugin marketplace.

        default: user

      - `user_id: string`

        The member's User ID.

  - `source: BetaPluginMarketplaceSource`

    Where the plugin marketplace's Plugins come from: `manual` when they are uploaded; `github`, `gitlab`, or `public_git` when they are synchronized from the Git repository the owner connected (nothing can be uploaded to such a marketplace). `directory` is Anthropic's own catalog, which this API does not list. A value this API does not yet name is returned as stored.

    - `"directory"`

    - `"github"`

    - `"gitlab"`

    - `"manual"`

    - `"public_git"`

  - `sync_status: "failed_auth" or "failed_content" or "failed_limits" or 3 more or null`

    Outcome of the plugin marketplace's most recent synchronization: one of `success`, `in_progress`, `failed_content`, `failed_transient`, `failed_auth`, `failed_limits`; a value this API does not yet name is returned as stored. Null until a synchronization is first attempted, so it is always null for a `manual` plugin marketplace.

    - `"failed_auth"`

    - `"failed_content"`

    - `"failed_limits"`

    - `"failed_transient"`

    - `"in_progress"`

    - `"success"`

- `next_page: string or null`

  Token to provide as `page` in the subsequent request to retrieve the next page of data.

### Example

```bash
curl https://api.anthropic.com/v1/organizations/plugin_marketplaces \
    -H 'anthropic-version: 2026-10-21' \
    -H "Authorization: Bearer $ANTHROPIC_API_KEY"
```

#### Response (200)

```json
{
  "data": [
    {
      "id": "marketplace_01HxQ3v9KpZ2mTn8RwLc4Ys7",
      "created_at": "2026-03-14T09:26:53.589793Z",
      "default_installation_preference": "auto_install",
      "last_sync_ended_at": "2026-03-14T09:26:53.589793Z",
      "last_sync_read_sha": "9fceb02d0ae598e95dc970b74767f19372d61af8",
      "name": "engineering-tools",
      "owner": {
        "type": "organization"
      },
      "source": "directory",
      "sync_status": "success",
      "type": "plugin_marketplace"
    }
  ],
  "next_page": "page_MjAyNi0wOS0xNlQxNDowNTowOVo"
}
```
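
To read every page, feed each response's `next_page` back in as `page`. This is a minimal sketch: the function name is hypothetical, it relies on `jq` being installed, and it assumes a null `next_page` marks the last page.

```bash
# Hypothetical helper: print the ID of every marketplace, across all pages.
# Assumption: next_page is null on the last page.
list_all_marketplace_ids() {
  local page='' body
  while :; do
    # Send the page parameter only once a token has been returned.
    if [ -n "$page" ]; then set -- --data-urlencode "page=$page"; else set --; fi
    # -f makes curl exit non-zero on an HTTP error, which stops the loop.
    body=$(curl -sSf -G https://api.anthropic.com/v1/organizations/plugin_marketplaces \
        --data-urlencode 'limit=1000' "$@" \
        -H 'anthropic-version: 2026-10-21' \
        -H "Authorization: Bearer $ANTHROPIC_API_KEY") || return 1
    printf '%s\n' "$body" | jq -r '.data[].id'
    # "// empty" turns a null token into an empty string.
    page=$(printf '%s\n' "$body" | jq -r '.next_page // empty')
    [ -n "$page" ] || break
  done
}
```

Using the maximum `limit` of `1000` keeps the number of requests, and so the draw on the shared 300-per-minute budget, as low as possible.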

## Get Plugin Marketplace

**GET** `/v1/organizations/plugin_marketplaces/{marketplace_id}`

Retrieve a plugin marketplace by ID.

**Accepted credentials:** an Admin API key with the `read:plugins` or `read:org_audit` scope, or a Compliance Access Key with the `read:compliance_org_data` scope. The `read:compliance_org_data` scope is accepted only while the Compliance API is enabled.

**Rate limit:** 300 requests per minute for the organization the key was created in (the parent organization, if the key has no organization of its own), shared by all Plugins API `GET` and validation requests.

The `anthropic-beta: ce-plugins-2026-09-01` header is accepted but not required. A request without it must send `anthropic-version`. The Plugins API is available to Claude Enterprise organizations only. It is not available to Claude Platform (Claude Console) organizations, or to organizations with HIPAA readiness enabled.

### Path parameters

- `marketplace_id: string`

  ID of the plugin marketplace (prefixed `marketplace_`).

### Query parameters

- `organization_id: optional string`

  A child organization to read instead of the organization the key was created in, given as the organization's UUID or its `org_`-prefixed ID. This applies to a `read:org_audit` or `read:compliance_org_data` key created for all of a parent organization's linked organizations. A value in neither form returns a 400; an organization that is not a child of the key's parent, or where the Plugins API is not available, returns a 404. Any other key may pass only its own organization's ID here; another organization returns a 404. A key with no organization of its own must always pass `organization_id`.
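
One way to support both kinds of key is to send `organization_id` only when a caller supplies it. The sketch below uses a hypothetical helper name and argument order.

```bash
# Hypothetical helper: get_marketplace MARKETPLACE_ID [ORGANIZATION_ID]
get_marketplace() {
  local id="$1" org="${2:-}"
  # Add organization_id only when a second argument was given.
  if [ -n "$org" ]; then set -- --data-urlencode "organization_id=$org"; else set --; fi
  curl -sS -G "https://api.anthropic.com/v1/organizations/plugin_marketplaces/$id" "$@" \
      -H 'anthropic-version: 2026-10-21' \
      -H "Authorization: Bearer $ANTHROPIC_API_KEY"
}
```

A key with no organization of its own would always call it with both arguments, for example `get_marketplace "$MARKETPLACE_ID" "$CHILD_ORG_ID"`, where `CHILD_ORG_ID` is a placeholder variable.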

### Headers

- `"anthropic-version": optional string`

  The version of the Claude API you want to use.

  Read more about versioning and our version history [here](https://platform.claude.com/docs/en/api/versioning?sdk=http).

- `"anthropic-beta": optional array of AnthropicBeta`

  Optional header to specify the beta version(s) you want to use.

  - `string`

  - `"computer-use-2024-10-22"`

  - `"computer-use-2025-01-24"`

  - `"output-128k-2025-02-19"`

  - `"mcp-client-2025-04-04"`

  - `"mcp-client-2025-11-20"`

  - `"dev-full-thinking-2025-05-14"`

  - `"interleaved-thinking-2025-05-14"`

  - `"code-execution-2025-05-22"`

  - `"context-1m-2025-08-07"`

  - `"context-management-2025-06-27"`

  - `"model-context-window-exceeded-2025-08-26"`

  - `"fast-mode-2026-02-01"`

  - `"output-300k-2026-03-24"`

  - `"user-profiles-2026-03-24"`

  - `"user-profiles-2026-08-18"`

  - `"user-profiles-2026-09-04"`

  - `"advisor-tool-2026-03-01"`

  - `"managed-agents-2026-04-01"`

  - `"dreaming-2026-04-21"`

  - `"thinking-token-count-2026-05-13"`

  - `"server-side-fallback-2026-06-01"`

  - `"server-side-fallback-2026-07-01"`

  - `"fallback-credit-2026-06-01"`

  - `"fallback-credit-2026-07-01"`

  - `"agent-memory-2026-07-22"`

  - `"mid-conversation-tool-changes-2026-07-01"`

  - `"compact-2026-01-12"`

  - `"computer-use-2025-11-24"`

  - `"mcp-tunnels-2026-06-22"`

  - `"structured-outputs-2025-11-13"`

  - `"task-budgets-2026-03-13"`

  - `"thinking-display-updates-2026-08-18"`

  - `"mid-conversation-output-config-2026-07-01"`

  - `"thinking-binding-controls-2026-08-01"`

  - `"mid-conversation-system-clear-at-2026-08-21"`

  - `"compact-2026-09-04"`

  - `"inline-tools-2026-09-15"`

  - `"mcp-client-2026-09-15"`

  - `"ce-plugins-2026-09-01"`

  - `"spend-limit-reads-2026-09-26"`

  - `"telemetry-destinations-2026-08-11"`

  - `"webhooks-2026-10-07"`

  - `"admin-user-sign-out-2026-10-08"`

  - `"message-threads-2026-08-12"`

  - `"analytics-usage-cost-2026-08-24"`

  - `"experimental-claude-tag-2026-10-21"`

  - `"admin-ip-allowlist-2026-10-22"`

  - `"ce-claude-code-managed-settings-2026-10-06"`

  - `"ce-connectors-2026-09-16"`

  - `"ce-project-tags-2026-10-09"`

  - `"efs-2026-10-01"`

  - `"google-managed-data-controls-2026-09-01"`

  - `"mcp-client-2026-11-21"`

  - `"platform-efs-attestation-2026-11-05"`

  - `"resumption-2026-10-08"`

  - `"thinking-display-titles-2026-12-01"`

  - `"user-profiles-billing-2026-10-01"`

### Returns

- `BetaPluginMarketplace object`

  - `type: "plugin_marketplace"`

    Always `plugin_marketplace`.

    default: plugin_marketplace

  - `id: string`

    The plugin marketplace's ID, prefixed `marketplace_`.

  - `created_at: string`

    RFC 3339. When the plugin marketplace was created.

    format: date-time

  - `default_installation_preference: BetaPluginInstallationPreference or null`

    For an organization plugin marketplace, the organization-wide installation setting applied to every Plugin in it that has no setting of its own. Null for a member's personal plugin marketplace. One of `required`, `auto_install`, `available`, `not_available`; a value this API does not yet name is returned as stored.

    - `"auto_install"`

    - `"available"`

    - `"not_available"`

    - `"required"`

  - `last_sync_ended_at: string or null`

    RFC 3339. When the most recently finished synchronization attempt ended, whatever its outcome. For a repository plugin marketplace on which no synchronization has run yet, the time it was created. Null for a plugin marketplace that is not synchronized from a repository.

    format: date-time

  - `last_sync_read_sha: string or null`

    The commit read by the last synchronization attempt that reached the repository, whether or not its content was then accepted (see `sync_status`); an attempt that ends in `failed_auth` or `failed_transient` leaves it unchanged. Null until an attempt has first read the repository, and for a plugin marketplace that is not synchronized from a repository.

  - `name: string`

    Fixed for the plugin marketplace's lifetime.

  - `owner: BetaPluginOwner`

    The organization, or the member whose personal plugin marketplace it is.

    - `BetaPluginOwnerOrganization object`

      - `type: "organization"`

        The Plugin lives in a plugin marketplace the organization owns.

        default: organization

    - `BetaPluginOwnerUser object`

      - `type: "user"`

        The Plugin lives in one member's personal plugin marketplace.

        default: user

      - `user_id: string`

        The member's User ID.

  - `source: BetaPluginMarketplaceSource`

    Where the plugin marketplace's Plugins come from: `manual` when they are uploaded; `github`, `gitlab`, or `public_git` when they are synchronized from the Git repository the owner connected (nothing can be uploaded to such a marketplace). `directory` is Anthropic's own catalog, which this API does not list. A value this API does not yet name is returned as stored.

    - `"directory"`

    - `"github"`

    - `"gitlab"`

    - `"manual"`

    - `"public_git"`

  - `sync_status: "failed_auth" or "failed_content" or "failed_limits" or 3 more or null`

    Outcome of the plugin marketplace's most recent synchronization: one of `success`, `in_progress`, `failed_content`, `failed_transient`, `failed_auth`, `failed_limits`; a value this API does not yet name is returned as stored. Null until a synchronization is first attempted, so it is always null for a `manual` plugin marketplace.

    - `"failed_auth"`

    - `"failed_content"`

    - `"failed_limits"`

    - `"failed_transient"`

    - `"in_progress"`

    - `"success"`

### Example

```bash
curl https://api.anthropic.com/v1/organizations/plugin_marketplaces/$MARKETPLACE_ID \
    -H 'anthropic-version: 2026-10-21' \
    -H "Authorization: Bearer $ANTHROPIC_API_KEY"
```

#### Response (200)

```json
{
  "id": "marketplace_01HxQ3v9KpZ2mTn8RwLc4Ys7",
  "created_at": "2026-03-14T09:26:53.589793Z",
  "default_installation_preference": "auto_install",
  "last_sync_ended_at": "2026-03-14T09:26:53.589793Z",
  "last_sync_read_sha": "9fceb02d0ae598e95dc970b74767f19372d61af8",
  "name": "engineering-tools",
  "owner": {
    "type": "organization"
  },
  "source": "directory",
  "sync_status": "success",
  "type": "plugin_marketplace"
}
```
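
Because `sync_status` can be null or hold a value this API does not yet name, code that branches on it needs a case for both. A minimal sketch follows; the function name and the message wording are illustrative, not returned by the API.

```bash
# Hypothetical helper: turn a sync_status value into a short description.
# The messages are illustrative only.
describe_sync_status() {
  case "$1" in
    success)                      echo 'last sync succeeded' ;;
    in_progress)                  echo 'sync running' ;;
    # These two outcomes leave last_sync_read_sha unchanged.
    failed_auth|failed_transient) echo "sync failed ($1), commit unchanged" ;;
    failed_content|failed_limits) echo "sync failed ($1)" ;;
    # jq -r prints a JSON null as the literal word "null".
    null)                         echo 'no sync attempted' ;;
    # Values the API does not yet name are returned as stored.
    *)                            echo "unrecognized status: $1" ;;
  esac
}
```

With the response saved to a file (here the placeholder `marketplace.out`), call it as `describe_sync_status "$(jq -r '.sync_status' marketplace.out)"`.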

## Update Plugin Marketplace

**POST** `/v1/organizations/plugin_marketplaces/{marketplace_id}`

Set the default installation setting of one of the organization's own plugin
marketplaces. Every Plugin in it that has no setting of its own, including Plugins
added later, gets this default as its organization-wide setting.

Pass the setting as `default_installation_preference`. A member's personal marketplace
cannot be updated here; the request returns a 403.

**Accepted credentials:** an Admin API key with the `write:plugins` scope.

**Rate limit:** 60 requests per minute per organization, shared by all Plugins API requests that create, change, or delete something.

The `anthropic-beta: ce-plugins-2026-09-01` header is accepted but not required. A request without it must send `anthropic-version`. The Plugins API is available to Claude Enterprise organizations only. It is not available to Claude Platform (Claude Console) organizations, or to organizations with HIPAA readiness enabled.

### Path parameters

- `marketplace_id: string`

  ID of the plugin marketplace (prefixed `marketplace_`).

### Headers

- `"anthropic-version": optional string`

  The version of the Claude API you want to use.

  Read more about versioning and our version history [here](https://platform.claude.com/docs/en/api/versioning?sdk=http).

- `"anthropic-beta": optional array of AnthropicBeta`

  Optional header to specify the beta version(s) you want to use.

  - `string`

  - `"computer-use-2024-10-22"`

  - `"computer-use-2025-01-24"`

  - `"output-128k-2025-02-19"`

  - `"mcp-client-2025-04-04"`

  - `"mcp-client-2025-11-20"`

  - `"dev-full-thinking-2025-05-14"`

  - `"interleaved-thinking-2025-05-14"`

  - `"code-execution-2025-05-22"`

  - `"context-1m-2025-08-07"`

  - `"context-management-2025-06-27"`

  - `"model-context-window-exceeded-2025-08-26"`

  - `"fast-mode-2026-02-01"`

  - `"output-300k-2026-03-24"`

  - `"user-profiles-2026-03-24"`

  - `"user-profiles-2026-08-18"`

  - `"user-profiles-2026-09-04"`

  - `"advisor-tool-2026-03-01"`

  - `"managed-agents-2026-04-01"`

  - `"dreaming-2026-04-21"`

  - `"thinking-token-count-2026-05-13"`

  - `"server-side-fallback-2026-06-01"`

  - `"server-side-fallback-2026-07-01"`

  - `"fallback-credit-2026-06-01"`

  - `"fallback-credit-2026-07-01"`

  - `"agent-memory-2026-07-22"`

  - `"mid-conversation-tool-changes-2026-07-01"`

  - `"compact-2026-01-12"`

  - `"computer-use-2025-11-24"`

  - `"mcp-tunnels-2026-06-22"`

  - `"structured-outputs-2025-11-13"`

  - `"task-budgets-2026-03-13"`

  - `"thinking-display-updates-2026-08-18"`

  - `"mid-conversation-output-config-2026-07-01"`

  - `"thinking-binding-controls-2026-08-01"`

  - `"mid-conversation-system-clear-at-2026-08-21"`

  - `"compact-2026-09-04"`

  - `"inline-tools-2026-09-15"`

  - `"mcp-client-2026-09-15"`

  - `"ce-plugins-2026-09-01"`

  - `"spend-limit-reads-2026-09-26"`

  - `"telemetry-destinations-2026-08-11"`

  - `"webhooks-2026-10-07"`

  - `"admin-user-sign-out-2026-10-08"`

  - `"message-threads-2026-08-12"`

  - `"analytics-usage-cost-2026-08-24"`

  - `"experimental-claude-tag-2026-10-21"`

  - `"admin-ip-allowlist-2026-10-22"`

  - `"ce-claude-code-managed-settings-2026-10-06"`

  - `"ce-connectors-2026-09-16"`

  - `"ce-project-tags-2026-10-09"`

  - `"efs-2026-10-01"`

  - `"google-managed-data-controls-2026-09-01"`

  - `"mcp-client-2026-11-21"`

  - `"platform-efs-attestation-2026-11-05"`

  - `"resumption-2026-10-08"`

  - `"thinking-display-titles-2026-12-01"`

  - `"user-profiles-billing-2026-10-01"`

### Body parameters

- `default_installation_preference: BetaPluginInstallationPreference`

  The organization-wide installation setting applied to every Plugin in the marketplace that has no setting of its own: one of `required`, `auto_install`, `available`, `not_available`. Once set, it can be changed but not removed.

  - `"auto_install"`

  - `"available"`

  - `"not_available"`

  - `"required"`

### Returns

- `BetaPluginMarketplace object`

  - `type: "plugin_marketplace"`

    Always `plugin_marketplace`.

    default: plugin_marketplace

  - `id: string`

    The plugin marketplace's ID, prefixed `marketplace_`.

  - `created_at: string`

    RFC 3339. When the plugin marketplace was created.

    format: date-time

  - `default_installation_preference: BetaPluginInstallationPreference or null`

    For an organization plugin marketplace, the organization-wide installation setting applied to every Plugin in it that has no setting of its own. Null for a member's personal plugin marketplace. One of `required`, `auto_install`, `available`, `not_available`; a value this API does not yet name is returned as stored.

    - `"auto_install"`

    - `"available"`

    - `"not_available"`

    - `"required"`

  - `last_sync_ended_at: string or null`

    RFC 3339. When the most recently finished synchronization attempt ended, whatever its outcome. For a repository plugin marketplace on which no synchronization has run yet, the time it was created. Null for a plugin marketplace that is not synchronized from a repository.

    format: date-time

  - `last_sync_read_sha: string or null`

    The commit read by the last synchronization attempt that reached the repository, whether or not its content was then accepted (see `sync_status`); an attempt that ends in `failed_auth` or `failed_transient` leaves it unchanged. Null until an attempt has first read the repository, and for a plugin marketplace that is not synchronized from a repository.

  - `name: string`

    Fixed for the plugin marketplace's lifetime.

  - `owner: BetaPluginOwner`

    The organization, or the member whose personal plugin marketplace it is.

    - `BetaPluginOwnerOrganization object`

      - `type: "organization"`

        The Plugin lives in a plugin marketplace the organization owns.

        default: organization

    - `BetaPluginOwnerUser object`

      - `type: "user"`

        The Plugin lives in one member's personal plugin marketplace.

        default: user

      - `user_id: string`

        The member's User ID.

  - `source: BetaPluginMarketplaceSource`

    Where the plugin marketplace's Plugins come from: `manual` when they are uploaded; `github`, `gitlab`, or `public_git` when they are synchronized from the Git repository the owner connected (nothing can be uploaded to such a marketplace). `directory` is Anthropic's own catalog, which this API does not list. A value this API does not yet name is returned as stored.

    - `"directory"`

    - `"github"`

    - `"gitlab"`

    - `"manual"`

    - `"public_git"`

  - `sync_status: "failed_auth" or "failed_content" or "failed_limits" or 3 more or null`

    Outcome of the plugin marketplace's most recent synchronization: one of `success`, `in_progress`, `failed_content`, `failed_transient`, `failed_auth`, `failed_limits`; a value this API does not yet name is returned as stored. Null until a synchronization is first attempted, so it is always null for a `manual` plugin marketplace.

    - `"failed_auth"`

    - `"failed_content"`

    - `"failed_limits"`

    - `"failed_transient"`

    - `"in_progress"`

    - `"success"`

### Errors

Any method can also return the general [HTTP errors](https://platform.claude.com/docs/en/api/errors?sdk=http).

Each code below is the value of `error.details.error_code` in the response body.

- `sandbox_egress_restricted` (HTTP status 403)

  The request came from a Claude sandbox with restricted network access, which is not allowed to make this request. Send it from outside the sandbox, or from a sandbox with unrestricted network access.
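
This method can return a 403 for more than one reason (a restricted sandbox, or a member's personal marketplace), so the status alone does not identify the cause. The sketch below reads `error.details.error_code` with `jq`; the function name and messages are hypothetical, and it assumes other 403 responses do not carry `sandbox_egress_restricted`.

```bash
# Hypothetical helper: explain a 403 response body read from standard input.
# Assumption: only the sandbox case carries sandbox_egress_restricted.
explain_403() {
  local code
  # A missing details object or error_code yields an empty string.
  code=$(jq -r '.error.details.error_code // empty')
  case "$code" in
    sandbox_egress_restricted) echo 'retry from outside the restricted sandbox' ;;
    '')                        echo 'no error code: check the marketplace owner' ;;
    *)                         echo "unhandled error code: $code" ;;
  esac
}
```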

### Example

```bash
curl https://api.anthropic.com/v1/organizations/plugin_marketplaces/$MARKETPLACE_ID \
    -H 'Content-Type: application/json' \
    -H 'anthropic-version: 2026-10-21' \
    -H "Authorization: Bearer $ANTHROPIC_API_KEY" \
    -d '{
          "default_installation_preference": "available"
        }'
```

#### Response (200)

```json
{
  "id": "marketplace_01HxQ3v9KpZ2mTn8RwLc4Ys7",
  "created_at": "2026-03-14T09:26:53.589793Z",
  "default_installation_preference": "auto_install",
  "last_sync_ended_at": "2026-03-14T09:26:53.589793Z",
  "last_sync_read_sha": "9fceb02d0ae598e95dc970b74767f19372d61af8",
  "name": "engineering-tools",
  "owner": {
    "type": "organization"
  },
  "source": "directory",
  "sync_status": "success",
  "type": "plugin_marketplace"
}
```
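
In a script, checking the value locally avoids spending a request from the 60-per-minute write budget on a typo. This is a minimal sketch with a hypothetical helper name; the accepted values are the four documented for `default_installation_preference`.

```bash
# Hypothetical helper: set_default_preference MARKETPLACE_ID PREFERENCE
set_default_preference() {
  # Reject anything outside the four documented values before sending.
  case "$2" in
    required|auto_install|available|not_available) ;;
    *) echo "unsupported preference: $2" >&2; return 2 ;;
  esac
  # -d makes curl send a POST request with this JSON body.
  curl -sS "https://api.anthropic.com/v1/organizations/plugin_marketplaces/$1" \
      -H 'Content-Type: application/json' \
      -H 'anthropic-version: 2026-10-21' \
      -H "Authorization: Bearer $ANTHROPIC_API_KEY" \
      -d "{\"default_installation_preference\": \"$2\"}"
}
```

The helper offers no way to clear the value, since the setting can be changed but not removed once set.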

## Validate Plugin Marketplace Repository

**POST** `/v1/organizations/plugin_marketplaces/validate_repository`

Check whether a plugin marketplace held in a public GitHub repository would
synchronize into claude.ai, without connecting or storing it.

To check a `.zip` of the marketplace directory instead, use Validate Plugin Marketplace Archive.

The report says whether `marketplace.json` is well-formed, which plugins a
synchronization would skip and why, and which plugins have warnings. A repository
that is missing, private, or has no such branch or commit is reported, not refused:
the response is a report with `valid: false`.

Plugin sources outside the marketplace are fetched anonymously from GitHub, so a
private one is reported as not found or as needing a GitHub sign-in. A source on any
other host is not fetched here, and the report notes that it will be checked when the
marketplace actually synchronizes.

Nothing is recorded on the Compliance API activity feed.

For a worked example, see [Validate marketplace content](https://platform.claude.com/docs/en/manage-claude/plugins-api?sdk=http#validate-marketplace-content)
in the Plugins API guide.

**Accepted credentials:** an Admin API key with the `read:plugins` or `write:plugins` scope; `read:org_audit` and `read:compliance_org_data` do not grant it.

**Rate limit:** 10 requests per minute per organization, shared by both validation endpoints. Each request also counts toward the 300 per minute that Plugins API `GET` requests share.

The `anthropic-beta: ce-plugins-2026-09-01` header is accepted but not required. A request without it must send `anthropic-version`. The Plugins API is available to Claude Enterprise organizations only. It is not available to Claude Platform (Claude Console) organizations, or to organizations with HIPAA readiness enabled.
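
Ten requests per minute works out to one every 6 seconds (60 / 10). As a rough sketch, the loop below spaces requests that far apart when validating several repositories. The function name is hypothetical, and it assumes no other client is using the same validation budget and that the URLs contain no characters that need JSON escaping.

```bash
# Hypothetical helper: validate each repository URL given as an argument.
# Assumptions: nothing else shares the 10-per-minute budget, and each URL
# is safe to place inside a JSON string as-is.
validate_repositories() {
  local first=1 url
  for url in "$@"; do
    # Wait 60 s / 10 requests = 6 s before every request except the first.
    [ "$first" -eq 1 ] || sleep 6
    first=0
    curl -sS https://api.anthropic.com/v1/organizations/plugin_marketplaces/validate_repository \
        -H 'Content-Type: application/json' \
        -H 'anthropic-version: 2026-10-21' \
        -H "Authorization: Bearer $ANTHROPIC_API_KEY" \
        -d "{\"repository_url\": \"$url\"}"
    echo  # End each report with a newline.
  done
}
```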

### Headers

- `"anthropic-version": optional string`

  The version of the Claude API you want to use.

  Read more about versioning and our version history [here](https://platform.claude.com/docs/en/api/versioning?sdk=http).

- `"anthropic-beta": optional array of AnthropicBeta`

  Optional header to specify the beta version(s) you want to use.

  - `string`

  - `"computer-use-2024-10-22"`

  - `"computer-use-2025-01-24"`

  - `"output-128k-2025-02-19"`

  - `"mcp-client-2025-04-04"`

  - `"mcp-client-2025-11-20"`

  - `"dev-full-thinking-2025-05-14"`

  - `"interleaved-thinking-2025-05-14"`

  - `"code-execution-2025-05-22"`

  - `"context-1m-2025-08-07"`

  - `"context-management-2025-06-27"`

  - `"model-context-window-exceeded-2025-08-26"`

  - `"fast-mode-2026-02-01"`

  - `"output-300k-2026-03-24"`

  - `"user-profiles-2026-03-24"`

  - `"user-profiles-2026-08-18"`

  - `"user-profiles-2026-09-04"`

  - `"advisor-tool-2026-03-01"`

  - `"managed-agents-2026-04-01"`

  - `"dreaming-2026-04-21"`

  - `"thinking-token-count-2026-05-13"`

  - `"server-side-fallback-2026-06-01"`

  - `"server-side-fallback-2026-07-01"`

  - `"fallback-credit-2026-06-01"`

  - `"fallback-credit-2026-07-01"`

  - `"agent-memory-2026-07-22"`

  - `"mid-conversation-tool-changes-2026-07-01"`

  - `"compact-2026-01-12"`

  - `"computer-use-2025-11-24"`

  - `"mcp-tunnels-2026-06-22"`

  - `"structured-outputs-2025-11-13"`

  - `"task-budgets-2026-03-13"`

  - `"thinking-display-updates-2026-08-18"`

  - `"mid-conversation-output-config-2026-07-01"`

  - `"thinking-binding-controls-2026-08-01"`

  - `"mid-conversation-system-clear-at-2026-08-21"`

  - `"compact-2026-09-04"`

  - `"inline-tools-2026-09-15"`

  - `"mcp-client-2026-09-15"`

  - `"ce-plugins-2026-09-01"`

  - `"spend-limit-reads-2026-09-26"`

  - `"telemetry-destinations-2026-08-11"`

  - `"webhooks-2026-10-07"`

  - `"admin-user-sign-out-2026-10-08"`

  - `"message-threads-2026-08-12"`

  - `"analytics-usage-cost-2026-08-24"`

  - `"experimental-claude-tag-2026-10-21"`

  - `"admin-ip-allowlist-2026-10-22"`

  - `"ce-claude-code-managed-settings-2026-10-06"`

  - `"ce-connectors-2026-09-16"`

  - `"ce-project-tags-2026-10-09"`

  - `"efs-2026-10-01"`

  - `"google-managed-data-controls-2026-09-01"`

  - `"mcp-client-2026-11-21"`

  - `"platform-efs-attestation-2026-11-05"`

  - `"resumption-2026-10-08"`

  - `"thinking-display-titles-2026-12-01"`

  - `"user-profiles-billing-2026-10-01"`

### Body parameters

- `repository_url: string`

  The `https://` URL of a public repository on github.com that holds the marketplace. The request returns a 400 if the URL is longer than 2,048 characters, uses any other host or scheme, has a port other than 443 or 80, contains credentials, or does not name exactly `owner/repo` (a trailing `.git` or `/` is accepted). A private or missing repository is reported in the response, not refused.

  minLength: 1

- `ref: optional string or null`

  The branch whose tip to validate, or the full 40-character SHA of the commit to validate. When omitted, the branch a synchronization would read is used (usually the repository's default branch); if that is not the default branch, the report's `ref` says which branch was read. The request returns a 400 if the value is empty, is longer than 255 characters, or contains `..` or a character other than ASCII letters, digits, `.`, `_`, `-`, `+`, and `/`. Any other value that is not a 40-character SHA is read as a branch name; if the repository has no such branch, the response is a report with `valid: false`, not a 400.

  minLength: 1
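
The rules for `ref` can be sketched as a local check that predicts whether a value would be rejected, read as a commit, or read as a branch. The function name is hypothetical; the server's response remains the authority.

```bash
# Hypothetical helper: print "invalid", "commit", or "branch" for a ref value.
classify_ref() {
  local LC_ALL=C ref="$1"  # The C locale keeps the ranges below ASCII-only.
  # Empty or longer than 255 characters: rejected with a 400.
  if [ -z "$ref" ] || [ "${#ref}" -gt 255 ]; then
    echo invalid
    return
  fi
  # Contains ".." or a character outside the allowed set: rejected with a 400.
  case "$ref" in
    *..*|*[!A-Za-z0-9._+/-]*) echo invalid; return ;;
  esac
  # A full SHA is exactly 40 hexadecimal characters.
  if [ "${#ref}" -eq 40 ]; then
    case "$ref" in
      *[!0-9a-fA-F]*) ;;
      *) echo commit; return ;;
    esac
  fi
  echo branch
}
```

A `branch` result means only that the value is well-formed; a branch that does not exist still comes back as a report with `valid: false`.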

### Returns

- `BetaPluginMarketplaceValidationReport object`

  The outcome of validating plugin marketplace content: a report, not a
  stored object, so nothing in it can be retrieved afterwards.

  - `type: "plugin_marketplace_validation_report"`

    Always `plugin_marketplace_validation_report`.

    default: plugin_marketplace_validation_report

  - `commit_sha: string or null`

    The full SHA of the commit that was validated. For a repository, the commit that was read. For an uploaded archive, the commit recorded in the archive's comment (as a Git host's download writes it; not verified), or null if there is none.

  - `manifest_error: string or null`

    Set when nothing could be validated: the repository or archive could not be read, or `marketplace.json` is missing, malformed, or over a limit. Null otherwise.

  - `manifest_error_code: string or null`

    A stable identifier for `manifest_error`; null when `manifest_error` is null. For these codes, try the same request again later: `marketplace_host_rate_limited`, `marketplace_host_server_error`, `marketplace_host_timeout`, `marketplace_host_unreachable`, `marketplace_repo_access_denied`, `marketplace_validate_deadline_exceeded`, `marketplace_validate_network_error`. Any other code usually means something to fix, which `manifest_error` describes. More codes may be added. `marketplace_validate_deadline_exceeded` can recur when plugin sources outside the marketplace are too many or too large.

  - `plugin_errors: array of BetaPluginMarketplaceValidationPluginErrorObject`

    One entry per plugin a synchronization would skip entirely, keyed by the plugin's name in marketplace.json.

    - `error: string`

      Why the plugin would be skipped by a synchronization.

    - `error_code: string`

      A stable identifier for the reason, and the value to branch on. For these codes, retry the same request later: `marketplace_host_rate_limited`, `marketplace_host_server_error`, `marketplace_host_timeout`, `marketplace_host_unreachable`, `marketplace_repo_access_denied`, `marketplace_sync_transient_fetch_budget_exhausted`. Any other code usually means something needs fixing, which `error` describes. More codes may be added.

    - `name: string`

      The plugin's name, as its entry in `marketplace.json` declares it.

  - `plugin_warnings: array of BetaPluginMarketplaceValidationPluginWarnings`

    One entry per plugin that has warnings, identified by the plugin's name in `marketplace.json`.

    - `name: string`

      The plugin's name, as its entry in `marketplace.json` declares it.

    - `warnings: array of BetaPluginMarketplaceValidationPluginWarning`

      The plugin's warnings.

      - `error_code: string`

        A stable identifier for the kind of warning. `message` says what to do, if anything. More codes may be added.

      - `message: string`

        What the warning is about, such as what would be left out and why.

  - `ref: string or null`

    For a repository, the branch that was read by name: the one requested or, if none was, the branch a synchronization of this repository is set to read. Null in three cases: no branch is named or set and the repository's default branch was read, the request was by commit SHA, or the request was for an uploaded archive.

  - `total_plugin_count: number`

    How many plugins `marketplace.json` declares; 0 when it could not be read.

  - `valid: boolean`

    True when `marketplace.json` is well-formed and no plugin would be skipped; warnings never make it false.
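
The retry lists for `manifest_error_code` and a plugin's `error_code` share five codes and differ in the rest. One way a client might branch on them is sketched here; the `next_step` helper and its `manifest`/`plugin` and `retry`/`fix` labels are hypothetical.

```bash
# Hypothetical helper.
# Usage: next_step manifest|plugin CODE
# Prints "retry" for a documented retryable code, otherwise "fix".
next_step() {
  case "$1:$2" in
    # Retryable at both levels.
    *:marketplace_host_rate_limited | \
    *:marketplace_host_server_error | \
    *:marketplace_host_timeout | \
    *:marketplace_host_unreachable | \
    *:marketplace_repo_access_denied) echo retry ;;
    # Listed only for manifest_error_code.
    manifest:marketplace_validate_deadline_exceeded | \
    manifest:marketplace_validate_network_error) echo retry ;;
    # Listed only for a plugin's error_code.
    plugin:marketplace_sync_transient_fetch_budget_exhausted) echo retry ;;
    # Everything else, including codes added later.
    *) echo fix ;;
  esac
}

next_step manifest marketplace_host_timeout               # prints: retry
next_step plugin marketplace_sync_plugin_missing_manifest # prints: fix
```

Because `marketplace_validate_deadline_exceeded` can recur, a cap on the number of retries is a sensible addition.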

### Errors

Any method can also return the general [HTTP errors](https://platform.claude.com/docs/en/api/errors?sdk=http).

Each code below is the value of `error.details.error_code` in the response body.

- `sandbox_egress_restricted` (HTTP status 403)

  The request came from a Claude sandbox with restricted network access, which is not allowed to make this request. Send it from outside the sandbox, or from a sandbox with unrestricted network access.

### Example

```bash
curl https://api.anthropic.com/v1/organizations/plugin_marketplaces/validate_repository \
    -H 'Content-Type: application/json' \
    -H 'anthropic-version: 2026-10-21' \
    -H "Authorization: Bearer $ANTHROPIC_API_KEY" \
    -d '{
          "repository_url": "https://github.com/example-org/example-marketplace",
          "ref": "main"
        }'
```
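
A branch tip can move between runs, so a script might pin validation to one commit by sending its full SHA as `ref`. A minimal sketch, assuming it runs inside a Git checkout whose `HEAD` is already pushed to the repository; `request_body` and `validate_head` are hypothetical helper names.

```bash
# Hypothetical helper: builds the JSON body.
# Assumption: neither argument contains characters that need JSON escaping.
request_body() {
  printf '{"repository_url": "%s", "ref": "%s"}' "$1" "$2"
}

# Hypothetical helper: validates the local HEAD commit of the given repository URL.
validate_head() {
  local sha
  sha=$(git rev-parse HEAD) || return 1 # the full commit SHA
  curl -sS https://api.anthropic.com/v1/organizations/plugin_marketplaces/validate_repository \
      -H 'Content-Type: application/json' \
      -H 'anthropic-version: 2026-10-21' \
      -H "Authorization: Bearer $ANTHROPIC_API_KEY" \
      -d "$(request_body "$1" "$sha")"
}

# validate_head https://github.com/example-org/example-marketplace
```

For a request by commit SHA, the report's `ref` is null.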

#### Response (200)

```json
{
  "commit_sha": "9fceb02d0ae598e95dc970b74767f19372d61af8",
  "manifest_error": "manifest_error",
  "manifest_error_code": "marketplace_sync_manifest_not_found",
  "plugin_errors": [
    {
      "error": "error",
      "error_code": "marketplace_sync_plugin_missing_manifest",
      "name": "name"
    }
  ],
  "plugin_warnings": [
    {
      "name": "name",
      "warnings": [
        {
          "error_code": "marketplace_sync_zipball_symlink_dangling",
          "message": "message"
        }
      ]
    }
  ],
  "ref": "main",
  "total_plugin_count": 0,
  "type": "plugin_marketplace_validation_report",
  "valid": false
}
```
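
To turn a report into one line per problem, a client can check `manifest_error` first, since it is set only when nothing could be validated. A minimal sketch, assuming `jq` is installed; `summarize_report` and its output format are hypothetical.

```bash
# Hypothetical helper: reads a validation report on stdin (requires jq).
summarize_report() {
  jq -r '
    if .manifest_error != null then
      # Nothing could be validated, so print only the manifest problem.
      "manifest \(.manifest_error_code): \(.manifest_error)"
    else
      # One line per skipped plugin, then one line per warning.
      (.plugin_errors[] | "skipped \(.name): \(.error_code)"),
      (.plugin_warnings[] | .name as $name | .warnings[]
        | "warning \($name): \(.error_code)")
    end'
}

# summarize_report < report.json   (report.json is a hypothetical saved response)
```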

## Validate Plugin Marketplace Archive

**POST** `/v1/organizations/plugin_marketplaces/validate_archive`

Check whether a plugin marketplace, uploaded as a `.zip` of the marketplace
directory, would synchronize into claude.ai, without connecting or storing it.

To check a public GitHub repository instead, use Validate Plugin Marketplace Repository.

The report says whether `marketplace.json` is well-formed, which plugins a
synchronization would skip and why, and which plugins have warnings. An archive
that cannot be read as a marketplace is reported, not refused: the response is a
report with `valid: false`.

Plugin sources outside the marketplace are fetched anonymously from GitHub, so a
private one is reported as not found or as needing a GitHub sign-in. A source on any
other host is not fetched during validation; the report notes that it will be
checked when the marketplace actually synchronizes.

Nothing is recorded on the Compliance API activity feed.

For a worked example, see [Validate marketplace content](https://platform.claude.com/docs/en/manage-claude/plugins-api?sdk=http#validate-marketplace-content)
in the Plugins API guide.

**Accepted credentials:** an Admin API key with the `read:plugins` or `write:plugins` scope; `read:org_audit` and `read:compliance_org_data` do not grant it.

**Rate limit:** 10 requests per minute per organization, shared by both validation endpoints. Each request also counts toward the 300 per minute that Plugins API `GET` requests share.

The `anthropic-beta: ce-plugins-2026-09-01` header is accepted but not required. A request without it must send `anthropic-version`. The Plugins API is available to Claude Enterprise organizations only. It is not available to Claude Platform (Claude Console) organizations, or to organizations with HIPAA readiness enabled.
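
A limit of 10 validation requests per minute works out to one request every 60 / 10 = 6 seconds. This sketch paces a batch of uploads at that interval; it assumes nothing else in the organization is calling either validation endpoint at the same time, and `validate_archives` is a hypothetical helper.

```bash
LIMIT_PER_MINUTE=10
INTERVAL=$((60 / LIMIT_PER_MINUTE)) # seconds between requests

# Hypothetical helper: validates each archive given as an argument.
# Assumption: this script is the organization's only validation caller.
validate_archives() {
  local first=1 archive
  for archive in "$@"; do
    # Wait before every request except the first.
    [ "$first" -eq 1 ] || sleep "$INTERVAL"
    first=0
    curl -sS https://api.anthropic.com/v1/organizations/plugin_marketplaces/validate_archive \
        -H 'anthropic-version: 2026-10-21' \
        -H "Authorization: Bearer $ANTHROPIC_API_KEY" \
        -F "archive=@$archive"
    echo # separate one response from the next
  done
}

# validate_archives first.zip second.zip   (hypothetical file names)
```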

### Headers

- `"anthropic-version": optional string`

  The version of the Claude API you want to use.

  Read more about versioning and our version history [here](https://platform.claude.com/docs/en/api/versioning?sdk=http).

- `"anthropic-beta": optional array of AnthropicBeta`

  Optional header to specify the beta version(s) you want to use.

  - `string`

  - `"computer-use-2024-10-22"`

  - `"computer-use-2025-01-24"`

  - `"output-128k-2025-02-19"`

  - `"mcp-client-2025-04-04"`

  - `"mcp-client-2025-11-20"`

  - `"dev-full-thinking-2025-05-14"`

  - `"interleaved-thinking-2025-05-14"`

  - `"code-execution-2025-05-22"`

  - `"context-1m-2025-08-07"`

  - `"context-management-2025-06-27"`

  - `"model-context-window-exceeded-2025-08-26"`

  - `"fast-mode-2026-02-01"`

  - `"output-300k-2026-03-24"`

  - `"user-profiles-2026-03-24"`

  - `"user-profiles-2026-08-18"`

  - `"user-profiles-2026-09-04"`

  - `"advisor-tool-2026-03-01"`

  - `"managed-agents-2026-04-01"`

  - `"dreaming-2026-04-21"`

  - `"thinking-token-count-2026-05-13"`

  - `"server-side-fallback-2026-06-01"`

  - `"server-side-fallback-2026-07-01"`

  - `"fallback-credit-2026-06-01"`

  - `"fallback-credit-2026-07-01"`

  - `"agent-memory-2026-07-22"`

  - `"mid-conversation-tool-changes-2026-07-01"`

  - `"compact-2026-01-12"`

  - `"computer-use-2025-11-24"`

  - `"mcp-tunnels-2026-06-22"`

  - `"structured-outputs-2025-11-13"`

  - `"task-budgets-2026-03-13"`

  - `"thinking-display-updates-2026-08-18"`

  - `"mid-conversation-output-config-2026-07-01"`

  - `"thinking-binding-controls-2026-08-01"`

  - `"mid-conversation-system-clear-at-2026-08-21"`

  - `"compact-2026-09-04"`

  - `"inline-tools-2026-09-15"`

  - `"mcp-client-2026-09-15"`

  - `"ce-plugins-2026-09-01"`

  - `"spend-limit-reads-2026-09-26"`

  - `"telemetry-destinations-2026-08-11"`

  - `"webhooks-2026-10-07"`

  - `"admin-user-sign-out-2026-10-08"`

  - `"message-threads-2026-08-12"`

  - `"analytics-usage-cost-2026-08-24"`

  - `"experimental-claude-tag-2026-10-21"`

  - `"admin-ip-allowlist-2026-10-22"`

  - `"ce-claude-code-managed-settings-2026-10-06"`

  - `"ce-connectors-2026-09-16"`

  - `"ce-project-tags-2026-10-09"`

  - `"efs-2026-10-01"`

  - `"google-managed-data-controls-2026-09-01"`

  - `"mcp-client-2026-11-21"`

  - `"platform-efs-attestation-2026-11-05"`

  - `"resumption-2026-10-08"`

  - `"thinking-display-titles-2026-12-01"`

  - `"user-profiles-billing-2026-10-01"`

### Body parameters (form-data)

- `archive: file`

  A `.zip` of the marketplace directory, with its contents either at the root or wrapped in one folder, as a Git host's download produces. Send it as a file part with a filename. It must be DEFLATE- or STORE-compressed and at most 32 MB. A part sent without a filename, a second `archive` part, or any other form field returns a 400; a larger archive returns a 413.

  format: binary
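
One way to produce an archive in this shape is `git archive`, which can wrap the files in one folder and stores the commit ID in the zip's comment. A minimal sketch, assuming the marketplace directory is the root of a Git repository and reading "32 MB" conservatively as 32,000,000 bytes; the helper names and the `marketplace/` folder name are hypothetical.

```bash
# Assumption: the stricter decimal reading of "32 MB".
MAX_BYTES=32000000

# Hypothetical helper: succeeds when the file is within the size limit.
fits_limit() {
  [ "$(($(wc -c < "$1")))" -le "$MAX_BYTES" ]
}

# Hypothetical helper. Usage: build_archive REPO_DIR OUTPUT_ZIP
build_archive() {
  # --prefix wraps every file in one folder; only committed files are included.
  git -C "$1" archive --format=zip --prefix=marketplace/ HEAD > "$2" || return 1
  if ! fits_limit "$2"; then
    echo "$2 is over $MAX_BYTES bytes and may return a 413" >&2
    return 1
  fi
}

# build_archive . marketplace.zip
```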

### Returns

- `BetaPluginMarketplaceValidationReport object`

  The outcome of validating plugin marketplace content: a report, not a
  stored object, so nothing in it can be retrieved afterwards.

  - `type: "plugin_marketplace_validation_report"`

    Always `plugin_marketplace_validation_report`.

    default: plugin_marketplace_validation_report

  - `commit_sha: string or null`

    The full SHA of the commit that was validated: for a repository, the commit that was read; for an uploaded archive, the commit recorded in the archive's comment (as a Git host's download writes it; not verified), else null.

  - `manifest_error: string or null`

    Set when nothing could be validated: the repository or archive could not be read, or `marketplace.json` is missing, malformed or over a limit. Null otherwise.

  - `manifest_error_code: string or null`

    A stable identifier for `manifest_error`; null when `manifest_error` is null. For these codes, retry the same request later: `marketplace_host_rate_limited`, `marketplace_host_server_error`, `marketplace_host_timeout`, `marketplace_host_unreachable`, `marketplace_repo_access_denied`, `marketplace_validate_deadline_exceeded`, `marketplace_validate_network_error`. Any other code usually means something needs fixing, which `manifest_error` describes. More codes may be added. `marketplace_validate_deadline_exceeded` can recur when the plugin sources outside the marketplace are too many or too large.

  - `plugin_errors: array of BetaPluginMarketplaceValidationPluginErrorObject`

    One entry per plugin a synchronization would skip entirely, identified by the plugin's name in `marketplace.json`.

    - `error: string`

      Why the plugin would be skipped by a synchronization.

    - `error_code: string`

      A stable identifier for the reason, and the value to branch on. For these codes, retry the same request later: `marketplace_host_rate_limited`, `marketplace_host_server_error`, `marketplace_host_timeout`, `marketplace_host_unreachable`, `marketplace_repo_access_denied`, `marketplace_sync_transient_fetch_budget_exhausted`. Any other code usually means something needs fixing, which `error` describes. More codes may be added.

    - `name: string`

      The plugin's name, as its entry in `marketplace.json` declares it.

  - `plugin_warnings: array of BetaPluginMarketplaceValidationPluginWarnings`

    One entry per plugin that has warnings, identified by the plugin's name in `marketplace.json`.

    - `name: string`

      The plugin's name, as its entry in `marketplace.json` declares it.

    - `warnings: array of BetaPluginMarketplaceValidationPluginWarning`

      The plugin's warnings.

      - `error_code: string`

        A stable identifier for the kind of warning. `message` says what to do, if anything. More codes may be added.

      - `message: string`

        What the warning is about, such as what would be left out and why.

  - `ref: string or null`

    For a repository, the branch that was read by name: the one requested or, if none was, the branch a synchronization of this repository is set to read. Null in three cases: no branch is named or set and the repository's default branch was read, the request was by commit SHA, or the request was for an uploaded archive.

  - `total_plugin_count: number`

    How many plugins `marketplace.json` declares; 0 when it could not be read.

  - `valid: boolean`

    True when `marketplace.json` is well-formed and no plugin would be skipped; warnings never make it false.

### Errors

Any method can also return the general [HTTP errors](https://platform.claude.com/docs/en/api/errors?sdk=http).

Each code below is the value of `error.details.error_code` in the response body.

- `unsupported_charset` (HTTP status 400)

  The request's `Content-Type` header names a charset other than UTF-8, ISO-8859-1 or US-ASCII. Send the request with no charset, or with one of these.

- `sandbox_egress_restricted` (HTTP status 403)

  The request came from a Claude sandbox with restricted network access, which is not allowed to make this request. Send it from outside the sandbox, or from a sandbox with unrestricted network access.
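
A client might read these codes from an error response as sketched here, assuming `jq` is installed and that a general HTTP error may carry no `error.details.error_code`. The `explain_error` helper and its messages are hypothetical.

```bash
# Hypothetical helper: reads an error response body on stdin (requires jq).
explain_error() {
  local code
  # Assumption: the code may be absent, so fall back to "none".
  code=$(jq -r '.error.details.error_code // "none"')
  case $code in
    unsupported_charset)
      echo "resend with no charset, or with UTF-8, ISO-8859-1 or US-ASCII" ;;
    sandbox_egress_restricted)
      echo "resend from outside the restricted sandbox" ;;
    none)
      echo "general HTTP error" ;;
    *)
      echo "unrecognized code: $code" ;;
  esac
}

# explain_error < error.json   (error.json is a hypothetical saved response)
```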

### Example

```bash
curl https://api.anthropic.com/v1/organizations/plugin_marketplaces/validate_archive \
    -H 'Content-Type: multipart/form-data' \
    -H 'anthropic-version: 2026-10-21' \
    -H "Authorization: Bearer $ANTHROPIC_API_KEY" \
    -F 'archive=@/path/to/archive'
```

#### Response (200)

```json
{
  "commit_sha": "9fceb02d0ae598e95dc970b74767f19372d61af8",
  "manifest_error": "manifest_error",
  "manifest_error_code": "marketplace_sync_manifest_not_found",
  "plugin_errors": [
    {
      "error": "error",
      "error_code": "marketplace_sync_plugin_missing_manifest",
      "name": "name"
    }
  ],
  "plugin_warnings": [
    {
      "name": "name",
      "warnings": [
        {
          "error_code": "marketplace_sync_zipball_symlink_dangling",
          "message": "message"
        }
      ]
    }
  ],
  "ref": "main",
  "total_plugin_count": 0,
  "type": "plugin_marketplace_validation_report",
  "valid": false
}
```
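
An invalid marketplace still comes back as a report, so a CI step has to look at `valid` rather than the HTTP status. A minimal sketch, assuming `jq` is installed; `gate_report` and its `strict` mode are hypothetical and not part of the API.

```bash
# Hypothetical helper: reads a response on stdin and sets the exit status.
# jq -e exits non-zero when the result is false or null, so a JSON error
# body with no `valid` field also fails the check.
gate_report() {
  if [ "${1:-}" = strict ]; then
    # Warnings never make `valid` false, so strict mode checks them separately.
    jq -e '.valid and (.plugin_warnings | length == 0)' > /dev/null
  else
    jq -e '.valid' > /dev/null
  fi
}

# gate_report strict < report.json   (report.json is a hypothetical saved response)
```

When piping `curl` straight into the helper, `set -o pipefail` makes the step fail if `curl` itself fails.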

## Domain types

### Beta Plugin Marketplace

- `BetaPluginMarketplace object`

  - `type: "plugin_marketplace"`

    Always `plugin_marketplace`.

    default: plugin_marketplace

  - `id: string`

    The plugin marketplace's ID, prefixed `marketplace_`.

  - `created_at: string`

    RFC 3339. When the plugin marketplace was created.

    format: date-time

  - `default_installation_preference: BetaPluginInstallationPreference or null`

    For an organization plugin marketplace, the organization-wide setting that applies to every Plugin in it that has no setting of its own. Null for a member's personal plugin marketplace. One of `required`, `auto_install`, `available`, `not_available`; a value this API does not yet name is returned as stored.

    - `"auto_install"`

    - `"available"`

    - `"not_available"`

    - `"required"`

  - `last_sync_ended_at: string or null`

    RFC 3339. When the most recently finished synchronization attempt ended, whatever its outcome. For a repository plugin marketplace that has not been synchronized yet, when the plugin marketplace was created. Null for a plugin marketplace that is not synchronized from a repository.

    format: date-time

  - `last_sync_read_sha: string or null`

    The commit read by the last synchronization attempt that reached the repository, whether or not its content was then accepted (see `sync_status`). An attempt that ends `failed_auth` or `failed_transient` leaves it unchanged. Null until an attempt has first read the repository, and for a plugin marketplace that is not synchronized from a repository.

  - `name: string`

    The plugin marketplace's name, fixed for its lifetime.

  - `owner: BetaPluginOwner`

    The organization, or the member whose personal plugin marketplace it is.

    - `BetaPluginOwnerOrganization object`

      - `type: "organization"`

        The Plugin lives in a plugin marketplace the organization owns.

        default: organization

    - `BetaPluginOwnerUser object`

      - `type: "user"`

        The Plugin lives in one member's personal plugin marketplace.

        default: user

      - `user_id: string`

        The member's User ID.

  - `source: BetaPluginMarketplaceSource`

    Where the plugin marketplace's Plugins come from: `manual` when they are uploaded; `github`, `gitlab` or `public_git` when they are synchronized from the Git repository the owner connected, in which case nothing can be uploaded to the plugin marketplace. `directory` is Anthropic's own catalog, which this API does not list. A value this API does not yet name is returned as stored.

    - `"directory"`

    - `"github"`

    - `"gitlab"`

    - `"manual"`

    - `"public_git"`

  - `sync_status: "failed_auth" or "failed_content" or "failed_limits" or 3 more or null`

    Outcome of the plugin marketplace's most recent synchronization: one of `success`, `in_progress`, `failed_content`, `failed_transient`, `failed_auth`, `failed_limits`; a value this API does not yet name is returned as stored. Null until a synchronization is first attempted, so it is always null for a `manual` plugin marketplace.

    - `"failed_auth"`

    - `"failed_content"`

    - `"failed_limits"`

    - `"failed_transient"`

    - `"in_progress"`

    - `"success"`
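
Since `sync_status` can be null or a value this API does not yet name, a client needs a branch for each. This sketch also separates the two failures that leave `last_sync_read_sha` unchanged; `describe_sync` and its messages are hypothetical, and it assumes a JSON null arrives as the string `null`, as `jq -r` prints it.

```bash
# Hypothetical helper. Usage: describe_sync SYNC_STATUS
describe_sync() {
  case $1 in
    # Assumption: JSON null is passed in as the string "null".
    null) echo "never attempted" ;;
    success) echo "synchronized" ;;
    in_progress) echo "running" ;;
    # These attempts leave last_sync_read_sha unchanged.
    failed_auth | failed_transient) echo "failed, last_sync_read_sha unchanged" ;;
    failed_content | failed_limits) echo "failed" ;;
    # Values the API does not yet name are returned as stored.
    *) echo "unrecognized: $1" ;;
  esac
}

describe_sync null        # prints: never attempted
describe_sync failed_auth # prints: failed, last_sync_read_sha unchanged
```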

### Beta Plugin Marketplace Source

- `BetaPluginMarketplaceSource = "directory" or "github" or "gitlab" or 2 more`

  - `"directory"`

  - `"github"`

  - `"gitlab"`

  - `"manual"`

  - `"public_git"`

### Beta Plugin Marketplace Validation Plugin Error Object

- `BetaPluginMarketplaceValidationPluginErrorObject object`

  - `error: string`

    Why the plugin would be skipped by a synchronization.

  - `error_code: string`

    A stable identifier for the reason, and the value to branch on. For these codes, retry the same request later: `marketplace_host_rate_limited`, `marketplace_host_server_error`, `marketplace_host_timeout`, `marketplace_host_unreachable`, `marketplace_repo_access_denied`, `marketplace_sync_transient_fetch_budget_exhausted`. Any other code usually means something needs fixing, which `error` describes. More codes may be added.

  - `name: string`

    The plugin's name, as its entry in `marketplace.json` declares it.

### Beta Plugin Marketplace Validation Plugin Warning

- `BetaPluginMarketplaceValidationPluginWarning object`

  - `error_code: string`

    A stable identifier for the kind of warning. `message` says what to do, if anything. More codes may be added.

  - `message: string`

    What the warning is about, such as what would be left out and why.

### Beta Plugin Marketplace Validation Plugin Warnings

- `BetaPluginMarketplaceValidationPluginWarnings object`

  - `name: string`

    The plugin's name, as its entry in `marketplace.json` declares it.

  - `warnings: array of BetaPluginMarketplaceValidationPluginWarning`

    The plugin's warnings.

    - `error_code: string`

      A stable identifier for the kind of warning. `message` says what to do, if anything. More codes may be added.

    - `message: string`

      What the warning is about, such as what would be left out and why.

### Beta Plugin Marketplace Validation Report

- `BetaPluginMarketplaceValidationReport object`

  The outcome of validating plugin marketplace content: a report, not a
  stored object, so nothing in it can be retrieved afterwards.

  - `type: "plugin_marketplace_validation_report"`

    Always `plugin_marketplace_validation_report`.

    default: plugin_marketplace_validation_report

  - `commit_sha: string or null`

    The full SHA of the commit that was validated: for a repository, the commit that was read; for an uploaded archive, the commit recorded in the archive's comment (as a Git host's download writes it; not verified), else null.

  - `manifest_error: string or null`

    Set when nothing could be validated: the repository or archive could not be read, or `marketplace.json` is missing, malformed or over a limit. Null otherwise.

  - `manifest_error_code: string or null`

    A stable identifier for `manifest_error`; null when `manifest_error` is null. For these codes, retry the same request later: `marketplace_host_rate_limited`, `marketplace_host_server_error`, `marketplace_host_timeout`, `marketplace_host_unreachable`, `marketplace_repo_access_denied`, `marketplace_validate_deadline_exceeded`, `marketplace_validate_network_error`. Any other code usually means something needs fixing, which `manifest_error` describes. More codes may be added. `marketplace_validate_deadline_exceeded` can recur when the plugin sources outside the marketplace are too many or too large.

  - `plugin_errors: array of BetaPluginMarketplaceValidationPluginErrorObject`

    One entry per plugin a synchronization would skip entirely, identified by the plugin's name in `marketplace.json`.

    - `error: string`

      Why the plugin would be skipped by a synchronization.

    - `error_code: string`

      A stable identifier for the reason, and the value to branch on. For these codes, retry the same request later: `marketplace_host_rate_limited`, `marketplace_host_server_error`, `marketplace_host_timeout`, `marketplace_host_unreachable`, `marketplace_repo_access_denied`, `marketplace_sync_transient_fetch_budget_exhausted`. Any other code usually means something needs fixing, which `error` describes. More codes may be added.

    - `name: string`

      The plugin's name, as its entry in `marketplace.json` declares it.

  - `plugin_warnings: array of BetaPluginMarketplaceValidationPluginWarnings`

    One entry per plugin that has warnings, identified by the plugin's name in `marketplace.json`.

    - `name: string`

      The plugin's name, as its entry in `marketplace.json` declares it.

    - `warnings: array of BetaPluginMarketplaceValidationPluginWarning`

      The plugin's warnings.

      - `error_code: string`

        A stable identifier for the kind of warning. `message` says what to do, if anything. More codes may be added.

      - `message: string`

        What the warning is about, such as what would be left out and why.

  - `ref: string or null`

    For a repository, the branch that was read by name: the one requested or, if none was, the branch a synchronization of this repository is set to read. Null in three cases: no branch is named or set and the repository's default branch was read, the request was by commit SHA, or the request was for an uploaded archive.

  - `total_plugin_count: number`

    How many plugins `marketplace.json` declares; 0 when it could not be read.

  - `valid: boolean`

    True when `marketplace.json` is well-formed and no plugin would be skipped; warnings never make it false.