---
title: Plugins
url: https://platform.claude.com/docs/en/api/beta/organization/analytics/plugins
---

# Plugins

## Get Plugin Usage

**GET** `/v1/organizations/analytics/plugins`

Get paginated per-plugin install and invocation usage for a given day or date range.

Returns plugin usage metrics for the organization across Claude Code,
Cowork, and Chat and Cowork unified (Cowork's features inside claude.ai
chat), sorted by plugin name. The `plugin_name` value `third-party` is an
aggregate bucket, not a plugin: it collects plugin activity, from any
surface, for which the reporting client did not provide a plugin name. As
a result, an organization's own plugins can contribute both to their own
named rows and to this bucket.

The `plugin_name` value `anthropic-skills` is usually not a plugin that
members installed. It collects use of skills that the Claude desktop app
adds to some of the Cowork and Claude Code sessions it runs, such as
Anthropic's built-in skills and skills enabled on a member's account.
Skills used in chat or in cloud sessions almost never add to this row, so
its counts can fall even when overall skill use does not, for example when
work moves to chat or cloud sessions after Chat and Cowork unified is
turned on.
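
When totaling usage, it may help to keep these two special rows apart from named plugins. The following is a minimal sketch, assuming the rows have already been flattened to tab-separated `plugin_name` and `invocation_count` lines. The `summarize_rows` helper and the sample counts are hypothetical.

```bash
# Hypothetical helper. Assumes stdin lines of the form:
#   plugin_name<TAB>invocation_count
summarize_rows() {
  awk -F '\t' '
    # Total the two special rows separately from named plugins.
    $1 == "third-party" || $1 == "anthropic-skills" { other += $2; next }
    { named += $2 }
    END { printf "named=%d other=%d\n", named, other }
  '
}

# Made-up sample counts.
printf 'serena\t40\nthird-party\t25\nanthropic-skills\t10\n' | summarize_rows
# prints: named=40 other=35
```

The `named` total is best read as a lower bound, because some activity from an organization's own plugins can land in `third-party`.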

Skill use recorded without any plugin does not appear in any `/plugins`
row. `third-party` does not collect it, because that row is for plugins
whose name was not provided. Outside those desktop sessions, this
plugin-less use can include skills enabled on a member's account. Use
`/skills` to track skill use.

Use `group_by[]` to break usage out per member, per RBAC group, or per
product surface, and `filter[]` to scope results; the parameter
descriptions list the supported dimensions. Use `starting_date` and
`ending_date` to select range-rollup mode, as on `/skills`. Requires an
API key with the `read:analytics` scope.
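
As a sketch of how these options combine, the function below requests a range rollup grouped by product and scoped to one RBAC group. The function name and its arguments are hypothetical; the URL, headers, and query parameters are the ones documented on this page, and `ANTHROPIC_API_KEY` is assumed to hold a key with the `read:analytics` scope.

```bash
# Hypothetical helper.
# Usage: plugin_usage_by_product START END RBAC_GROUP_ID
# Assumes ANTHROPIC_API_KEY is set. -G moves the data into the query
# string, and -g turns off curl's URL globbing of [ and ].
# The two product filters are ORed together; the rbac_group_id filter
# is ANDed with them because it is a different dimension.
plugin_usage_by_product() {
  curl -sS -g -G https://api.anthropic.com/v1/organizations/analytics/plugins \
    -H 'anthropic-version: 2026-10-21' \
    -H "Authorization: Bearer $ANTHROPIC_API_KEY" \
    --data-urlencode "starting_date=$1" \
    --data-urlencode "ending_date=$2" \
    --data-urlencode 'group_by[]=product' \
    --data-urlencode 'filter[]=product:claude_code' \
    --data-urlencode 'filter[]=product:cowork' \
    --data-urlencode "filter[]=rbac_group_id:$3"
}
```

Because `ending_date` is exclusive, `plugin_usage_by_product 2026-03-01 2026-03-08 "$GROUP_ID"` covers March 1 through March 7.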

### Query parameters

- `date: optional string`

  UTC date in YYYY-MM-DD format. The day to get plugin usage for. Data is typically available with a 1-day lag (varies by query; the error for a too-recent date names the latest available day) and may be revised by a few percent over the following days. No earlier than 2026-01-01.

  format: date

- `ending_date: optional string`

  UTC date in YYYY-MM-DD format. End of the date range (exclusive); only valid with `starting_date`. Data is typically available with a 1-day lag (varies by query; the error for a too-recent date names the latest available day), so this can be at most today. When omitted, it defaults to today, resolved once when the first page is served and reused for the rest of the pagination sequence. At most 366 days after `starting_date`.

  format: date

- `"filter[]": optional array of string`

  Filters as `dimension:value`, e.g. `filter[]=rbac_group_id:{id}`. Repeat the parameter to add filters: values within one dimension are combined with OR, and different dimensions are combined with AND. An unsupported dimension returns 400. At most 100 entries. Supported dimensions on this endpoint and their value forms:

  - `plugin_name` matches case-insensitively.

  - `product` is `chat_cowork_unified`, `claude_code`, or `cowork` (the only surfaces with plugin attribution). `chat_cowork_unified` is accepted only where Chat and Cowork unified is available.

  - `rbac_group_id` takes the tagged id (`rbac_group_...`, as emitted in responses and by the spend-limits API) or a bare group UUID, and matches users who held the group at any point during each covered UTC day (time-of-usage attribution).

  - `user_id` takes a tagged user id (`user_...`), as emitted in responses.

  maxItems: 100

- `"group_by[]": optional array of BetaAnalyticsPluginGroupBy`

  Dimensions to break results out by (e.g. `group_by[]=user_id`). Supported on this endpoint: `product`, `rbac_group_id`, `user_id`. On this endpoint `product` takes the values `chat_cowork_unified`, `claude_code`, or `cowork` only (the surfaces with plugin attribution). Grouped rows carry the requested dimension values as additional fields and paginate like ungrouped responses via `next_page`; an unsupported dimension returns 400. `rbac_group_id` attributes a user to every group they held at any point during each covered UTC day, so grouped rows are not an exclusive partition and can sum above org-level totals. At most 100 entries.

  maxItems: 100

  - `"product"`

  - `"rbac_group_id"`

  - `"user_id"`

- `limit: optional number`

  Number of results per page (1-1000, default 100).

  minimum: 1, maximum: 1000

- `order: optional BetaAnalyticsOrder`

  Sort direction: `asc` or `desc`. Applies to `order_by`, or to the endpoint's default sort field when `order_by` is omitted. Defaults to `asc` for the endpoint's default sort field and to `desc` when `order_by` names a metric (a top-N ranking).

  - `"asc"`

  - `"desc"`

- `order_by: optional string`

  Sort field. Supported on this endpoint: `plugin_name`, `distinct_user_count`, `install_count`, `invocation_count`. An unsupported value returns 400. The default is `plugin_name`. Sending that value explicitly, or sending `order` without `order_by`, returns 400 if the request also has `group_by[]` or a filter on `product`, `rbac_group_id`, or `user_id`.

- `page: optional string`

  Opaque cursor from a previous response's `next_page` field.

- `starting_date: optional string`

  UTC date in YYYY-MM-DD format. Start of a date range (inclusive). Use either `date` or `starting_date`, not both. Enables rollup mode: one row per entity, aggregated over the whole range. Addable counters are summed across days, and a distinct count is never summed where summing could double-count. Instead, its range value is one of the following (each field's own description says which): recomputed exactly over the window; approximate, with typical error under 2%; null; or, for the creation-event counts (whose per-day values cannot overlap), a per-day sum that is itself exact. Data is typically available with a 1-day lag (varies by query; the error for a too-recent date names the latest available day) and may be revised by a few percent over the following days. No earlier than 2026-01-01.

  format: date
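
Some of these parameters constrain each other, so a client might check combinations before sending a request. The sketch below uses a hypothetical `check_params` helper that takes `name=value` arguments. It assumes the sort restriction applies to sorting by `plugin_name` (explicitly, or implicitly via `order` alone), and it covers only three rules rather than the API's full validation.

```bash
# Hypothetical pre-flight check. Prints a reason to stderr and returns 1
# when the name=value arguments break one of the rules below.
check_params() {
  local has_date='' has_start='' has_end='' has_order='' order_by='' scoped='' p
  for p in "$@"; do
    case $p in
      date=*) has_date=1 ;;
      starting_date=*) has_start=1 ;;
      ending_date=*) has_end=1 ;;
      order=*) has_order=1 ;;
      order_by=*) order_by=${p#order_by=} ;;
      'group_by[]='* | 'filter[]=product:'* | 'filter[]=rbac_group_id:'* | 'filter[]=user_id:'*)
        scoped=1 ;;
    esac
  done

  if [ -n "$has_date" ] && [ -n "$has_start" ]; then
    echo 'use either date or starting_date, not both' >&2
    return 1
  fi
  if [ -n "$has_end" ] && [ -z "$has_start" ]; then
    echo 'ending_date requires starting_date' >&2
    return 1
  fi
  # Assumption: the restriction covers sorting by plugin_name only.
  if [ -n "$scoped" ]; then
    if [ "$order_by" = plugin_name ] || { [ -n "$has_order" ] && [ -z "$order_by" ]; }; then
      echo 'cannot sort by plugin_name on a grouped or scoped request' >&2
      return 1
    fi
  fi
  return 0
}
```

For example, `check_params date=2026-03-01 'group_by[]=user_id' order=desc` is rejected because `order` is sent without `order_by` on a grouped request.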

### Headers

- `"anthropic-version": optional string`

  The version of the Claude API you want to use.

  Read more in the [versioning guide and version history](https://platform.claude.com/docs/en/api/versioning?sdk=http).

### Returns

- `data: array of BetaAnalyticsPluginActivity`

  - `claude_code_metrics: BetaAnalyticsPluginClaudeCodeMetrics`

    Claude Code activity metrics for a single plugin on a given day.

    - `distinct_session_plugin_used_count: number or null`

      Number of distinct Claude Code sessions in which the plugin was invoked. Null on aggregated rows where a distinct count cannot be computed.

  - `cowork_metrics: BetaAnalyticsPluginCoworkMetrics`

    Cowork activity metrics for a single plugin on a given day.

    - `distinct_session_plugin_used_count: number or null`

      Number of distinct Cowork sessions in which the plugin was invoked. Null on aggregated rows where a distinct count cannot be computed.

  - `distinct_user_count: number`

    Number of distinct users with recorded install or invocation activity for the plugin on the requested day (install-only users count). In date-range mode, the value is recomputed as an exact distinct count over the requested window, never a sum of per-day values.

  - `install_count: number or null`

    Number of distinct users who installed the plugin on the requested day. In date-range mode, the value is recomputed as an exact distinct count over the requested window, never a sum of per-day values.

  - `invocation_count: number`

    Number of plugin invocations on the requested day.

  - `organization_plugin_id: string or null`

    ID of the organization's own plugin that matches this row, or null if there's no match or the ID is unknown. The Plugins API uses the same ID. Usage reported for this ID may include other plugins with the same name. A future API version will move this ID to `plugin_id`.

  - `plugin_id: string or null`

    Same as `qualified_plugin_name`. A future API version will return the plugin's ID here instead.

  - `plugin_name: string`

    Name of the plugin.

  - `qualified_plugin_name: string or null`

    Plugin and marketplace name (e.g. `serena@claude-plugins-official`). Null if it isn't known.

  - `chat_cowork_unified_metrics: optional BetaAnalyticsPluginChatCoworkUnifiedMetrics or null`

    Plugin use recorded while members had Chat and Cowork unified (Cowork's features inside claude.ai chat) turned on. A count is null in date-range mode where it cannot be computed. Omitted from the response where Chat and Cowork unified is not available.

    - `distinct_session_plugin_used_count: number or null`

      Same measure as `cowork_metrics.distinct_session_plugin_used_count`, for activity recorded while members had Chat and Cowork unified turned on. Null on aggregated rows where a distinct count cannot be computed.

  - `product: optional string or null`

    Product that produced this row's activity: one of `chat`, `claude_code`, `cowork`, `office_agent`, or `chat_cowork_unified` (Chat and Cowork unified). These are the canonical Cost & Usage product names; an `office_agent` row's per-surface breakdown is in its `office_metrics`. On `/plugins`, only `cowork`, `claude_code`, and `chat_cowork_unified` occur (the only surfaces with plugin attribution). On `/artifacts`, only `chat`, `claude_code`, `cowork`, and `chat_cowork_unified` occur (the surfaces that create artifacts). `/apps/chat/projects` does not support the product dimension (a `product` entry in `group_by[]` or `filter[]` there is rejected). Present only when the request grouped by `product`.

  - `rbac_group_id: optional string or null`

    Tagged RBAC group identifier (`rbac_group_...`), matching the spend-limits API spelling. Present only when the request grouped by `rbac_group_id`.

  - `rbac_group_name: optional string or null`

    Resolved RBAC group display name, alongside `rbac_group_id` when name resolution is available. Null if the group has been deleted or its name could not be resolved; `rbac_group_id` remains the stable key.

  - `user_id: optional string or null`

    Tagged user identifier (e.g. `user_...`). Present only when the request grouped by `user_id`.

- `next_page: string or null`

  Opaque cursor for the next page, or null if there are no more results.
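
To illustrate why a range value of `distinct_user_count` is recomputed rather than summed, this small sketch compares the two approaches on made-up activity. The `day user` input format, the helper names, and the sample data are all hypothetical and do not come from the API.

```bash
# Hypothetical sample: one "day user" pair per line.
events='2026-03-01 user_a
2026-03-01 user_b
2026-03-02 user_a'

# Sum of per-day distinct users: counts each unique (day, user) pair.
sum_of_daily_distinct() {
  awk '!seen[$1 FS $2]++ { n++ } END { print n + 0 }'
}

# Distinct users over the whole window: counts each user once.
window_distinct() {
  awk '!seen[$2]++ { n++ } END { print n + 0 }'
}

printf '%s\n' "$events" | sum_of_daily_distinct  # prints 3 (user_a counted twice)
printf '%s\n' "$events" | window_distinct        # prints 2
```

The same overlap arises when grouping by `rbac_group_id`: a user who held two groups is counted in both rows, so the rows can sum above the org-level total.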

### Example

```bash
curl https://api.anthropic.com/v1/organizations/analytics/plugins \
    -H 'anthropic-version: 2026-10-21' \
    -H "Authorization: Bearer $ANTHROPIC_API_KEY"
```
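
A top-N ranking for a single day can be sketched by adding `date`, `order_by`, and `limit` to the same request. The `top_plugins` function and its arguments are hypothetical, and `ANTHROPIC_API_KEY` is assumed to be set.

```bash
# Hypothetical helper. Usage: top_plugins DAY [COUNT]
# order is omitted because it defaults to desc when order_by names a metric.
top_plugins() {
  curl -sS -G https://api.anthropic.com/v1/organizations/analytics/plugins \
    -H 'anthropic-version: 2026-10-21' \
    -H "Authorization: Bearer $ANTHROPIC_API_KEY" \
    --data-urlencode "date=$1" \
    --data-urlencode 'order_by=invocation_count' \
    --data-urlencode "limit=${2:-10}"
}
```

For example, `top_plugins 2026-03-01 5` asks for the five most-invoked rows on that day, which may include the `third-party` bucket.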

#### Response (200)

```json
{
  "data": [
    {
      "claude_code_metrics": {
        "distinct_session_plugin_used_count": 0
      },
      "cowork_metrics": {
        "distinct_session_plugin_used_count": 0
      },
      "distinct_user_count": 0,
      "install_count": 0,
      "invocation_count": 0,
      "organization_plugin_id": "organization_plugin_id",
      "plugin_id": "plugin_id",
      "plugin_name": "plugin_name",
      "qualified_plugin_name": "qualified_plugin_name",
      "chat_cowork_unified_metrics": {
        "distinct_session_plugin_used_count": 0
      },
      "product": "product",
      "rbac_group_id": "rbac_group_id",
      "rbac_group_name": "rbac_group_name",
      "user_id": "user_id"
    }
  ],
  "next_page": "next_page"
}
```
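
One way to walk every page is to feed `next_page` back as `page` until it comes back null. This is a minimal sketch with a hypothetical `fetch_all_pages` helper. It assumes the original query parameters are resent with each cursor and that the cursor contains no JSON escape sequences.

```bash
# Hypothetical helper. Usage: fetch_all_pages DAY
# Prints each page's JSON body; returns 1 if a request fails (curl -f).
fetch_all_pages() {
  local day="$1" page='' body
  while :; do
    # Assumption: date and limit are repeated on every request.
    # The page parameter is added only once a cursor is known.
    body=$(curl -sS -f -G https://api.anthropic.com/v1/organizations/analytics/plugins \
      -H 'anthropic-version: 2026-10-21' \
      -H "Authorization: Bearer $ANTHROPIC_API_KEY" \
      --data-urlencode "date=$day" \
      --data-urlencode 'limit=1000' \
      ${page:+--data-urlencode "page=$page"}) || return 1
    printf '%s\n' "$body"

    # Extract a string cursor; a null next_page yields an empty value.
    # Assumption: the cursor has no escaped characters.
    page=$(printf '%s\n' "$body" | sed -n 's/.*"next_page" *: *"\([^"]*\)".*/\1/p')
    [ -n "$page" ] || break
  done
}
```

The `sed` extraction avoids extra dependencies; where `jq` is available, `jq -r '.next_page // empty'` is a more robust way to read the cursor.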