---
title: Plugins
url: https://platform.claude.com/docs/en/api/beta/organization/plugins
---

# Plugins

## Create Plugin

**POST** `/v1/organizations/plugins`

Create an organization-owned Plugin and its first version by uploading the
version's files.

The upload is `multipart/form-data`. It carries the version's files, each sent as a
part named `files[]`, plus an optional `marketplace_id` and `release_notes`. The
manifest's `name` becomes the Plugin's `name`; `display_name`, `description`, and
`manifest_version` also come from the manifest.

`name` may contain lowercase letters (from any alphabet), digits, and hyphens, up
to 64 characters. Uppercase letters, spaces, underscores, and other punctuation are
rejected.
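
The naming rule can be checked locally before an upload. This is a minimal sketch, not the
server's validation: `is_valid_plugin_name` is a hypothetical helper, and it recognizes
non-ASCII lowercase letters only if the shell and its locale do.

```bash
# Hypothetical helper: succeeds when $1 looks like an acceptable Plugin name.
is_valid_plugin_name() {
  name=$1
  # The documented maximum is 64 characters.
  [ "${#name}" -le 64 ] || return 1
  # Reject any character that is not a lowercase letter, digit, or hyphen.
  case $name in
    *[![:lower:][:digit:]-]*) return 1 ;;
  esac
}

is_valid_plugin_name code-review-helper && echo valid   # valid
is_valid_plugin_name Code_Review || echo invalid        # invalid
```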

The `name` must be unique within the marketplace. A name already taken returns a
409 with `error_code` `plugin_name_taken` and, when a Plugin holds the name, that
Plugin's ID in `details.plugin_id`.

A Plugin going into the organization's library marketplace is also refused with a
409 when one of its skills has the same name as an organization skill that this API
does not list. The `error_code` is `skill_name_taken`, with that name in
`details.skill_name`. Rename the skill, or remove the organization skill in claude.ai.

A 503 with `error_code` `registration_pending` means the Plugin and its version were
stored (their IDs are in `details`) but are not yet usable in claude.ai. Do not retry
the create, because the retry would return `plugin_name_taken`. Instead, create a
version on the stored Plugin, which completes the registration.
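
A client might branch on these three failures by pairing the HTTP status with the
`error_code`. In this sketch, `next_step_after_create` and its messages are hypothetical,
and the caller is assumed to have already read both values from the response.

```bash
# Hypothetical helper: $1 is the HTTP status, $2 is the error_code.
next_step_after_create() {
  case "$1:$2" in
    409:plugin_name_taken)
      echo 'choose another name' ;;
    409:skill_name_taken)
      echo 'rename the skill, or remove the organization skill' ;;
    503:registration_pending)
      # The Plugin is already stored, so a second create would hit plugin_name_taken.
      echo 'do not retry; create a version on the stored Plugin' ;;
    *)
      echo 'see the general HTTP errors' ;;
  esac
}

next_step_after_create 503 registration_pending   # do not retry; create a version on the stored Plugin
```

Matching on both values keeps a generic "retry every 503" policy from catching `registration_pending`.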

For a worked example, see [Create a plugin](https://platform.claude.com/docs/en/manage-claude/plugins-api?sdk=http#create-a-plugin)
in the Plugins API guide.

**Accepted credentials:** an Admin API key with the `write:plugins` scope.

**Rate limit:** 60 requests per minute per organization, shared by all Plugins API requests that create, change, or delete something.
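
A limit of 60 requests per minute averages one request per second, so a bulk upload can stay within it by pausing between calls. This sketch assumes no other client in the organization is spending the same shared budget; `upload_archives` is a hypothetical helper.

```bash
# Hypothetical helper: creates one Plugin per .zip or .plugin archive argument.
upload_archives() {
  for archive in "$@"; do
    curl https://api.anthropic.com/v1/organizations/plugins \
        -H 'anthropic-version: 2026-10-21' \
        -H "Authorization: Bearer $ANTHROPIC_API_KEY" \
        -F "files[]=@$archive"
    echo
    # At least 1 second between requests keeps this loop at or under 60 per minute.
    # Assumption: nothing else is sending write requests for this organization.
    sleep 1
  done
}

# Usage (hypothetical archive names): upload_archives first.zip second.plugin
```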

The `anthropic-beta: ce-plugins-2026-09-01` header is accepted but not required. A request without it must send `anthropic-version`. The Plugins API is available to Claude Enterprise organizations only. It is not available to Claude Platform (Claude Console) organizations, or to organizations with HIPAA readiness enabled.

### Headers

- `"anthropic-version": optional string`

  The version of the Claude API you want to use.

  Read more about [versioning and our version history](https://platform.claude.com/docs/en/api/versioning?sdk=http).

- `"anthropic-beta": optional array of AnthropicBeta`

  Optional header to specify the beta version(s) you want to use.

  - `string`

  - `"computer-use-2024-10-22"`

  - `"computer-use-2025-01-24"`

  - `"output-128k-2025-02-19"`

  - `"mcp-client-2025-04-04"`

  - `"mcp-client-2025-11-20"`

  - `"dev-full-thinking-2025-05-14"`

  - `"interleaved-thinking-2025-05-14"`

  - `"code-execution-2025-05-22"`

  - `"context-1m-2025-08-07"`

  - `"context-management-2025-06-27"`

  - `"model-context-window-exceeded-2025-08-26"`

  - `"fast-mode-2026-02-01"`

  - `"output-300k-2026-03-24"`

  - `"user-profiles-2026-03-24"`

  - `"user-profiles-2026-08-18"`

  - `"user-profiles-2026-09-04"`

  - `"advisor-tool-2026-03-01"`

  - `"managed-agents-2026-04-01"`

  - `"dreaming-2026-04-21"`

  - `"thinking-token-count-2026-05-13"`

  - `"server-side-fallback-2026-06-01"`

  - `"server-side-fallback-2026-07-01"`

  - `"fallback-credit-2026-06-01"`

  - `"fallback-credit-2026-07-01"`

  - `"agent-memory-2026-07-22"`

  - `"mid-conversation-tool-changes-2026-07-01"`

  - `"compact-2026-01-12"`

  - `"computer-use-2025-11-24"`

  - `"mcp-tunnels-2026-06-22"`

  - `"structured-outputs-2025-11-13"`

  - `"task-budgets-2026-03-13"`

  - `"thinking-display-updates-2026-08-18"`

  - `"mid-conversation-output-config-2026-07-01"`

  - `"thinking-binding-controls-2026-08-01"`

  - `"mid-conversation-system-clear-at-2026-08-21"`

  - `"compact-2026-09-04"`

  - `"inline-tools-2026-09-15"`

  - `"mcp-client-2026-09-15"`

  - `"ce-plugins-2026-09-01"`

  - `"spend-limit-reads-2026-09-26"`

  - `"telemetry-destinations-2026-08-11"`

  - `"webhooks-2026-10-07"`

  - `"admin-user-sign-out-2026-10-08"`

  - `"message-threads-2026-08-12"`

  - `"analytics-usage-cost-2026-08-24"`

  - `"experimental-claude-tag-2026-10-21"`

  - `"admin-ip-allowlist-2026-10-22"`

  - `"ce-claude-code-managed-settings-2026-10-06"`

  - `"ce-connectors-2026-09-16"`

  - `"ce-project-tags-2026-10-09"`

  - `"efs-2026-10-01"`

  - `"google-managed-data-controls-2026-09-01"`

  - `"mcp-client-2026-11-21"`

  - `"platform-efs-attestation-2026-11-05"`

  - `"resumption-2026-10-08"`

  - `"thinking-display-titles-2026-12-01"`

  - `"user-profiles-billing-2026-10-01"`

### Body parameters (form-data)

- `"files[]": array of file`

  The version's files, sent either as one part per file or as a single `.zip` or `.plugin` archive holding them all. When sending one part per file, set each part's filename to the file's path within the Plugin (for example `skills/review-pr/SKILL.md`). On the wire each part is named `files[]`; a part named plain `files` is not read. With cURL, use `-F 'files[]=@SKILL.md;filename=skills/review-pr/SKILL.md'`. The files must include the manifest, `.claude-plugin/plugin.json`.

- `marketplace_id: optional string`

  ID of the organization-owned plugin marketplace to create the Plugin in (prefixed `marketplace_`). It must be a `manual` marketplace, one whose Plugins are uploaded rather than synchronized from a repository. When omitted, the Plugin is created in the organization's library marketplace, an organization-owned `manual` marketplace created on first use.

- `release_notes: optional string`

  Release notes stored with the version and shown in its version history in claude.ai; up to 5,000 characters.

  maxLength: 5000
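
One way to send the one-part-per-file form is to walk a local Plugin directory and use each relative path as the part's filename. This is a sketch: `create_plugin_from_dir` is a hypothetical helper, it uploads every regular file under the directory, and it assumes paths contain no newlines, commas, semicolons, or quotes, which would need extra quoting for cURL.

```bash
# Hypothetical helper: $1 is the Plugin directory, $2 is optional release notes.
# The body runs in a subshell, so the cd does not affect the caller.
create_plugin_from_dir() (
  dir=$1 notes=${2:-}
  cd "$dir" || exit 1
  if [ ! -f .claude-plugin/plugin.json ]; then
    echo "missing .claude-plugin/plugin.json in $dir" >&2
    exit 1
  fi
  find . -type f | sort | {
    set --
    while IFS= read -r path; do
      path=${path#./}
      # One files[] part per file, named by its path within the Plugin.
      set -- "$@" -F "files[]=@$path;filename=$path"
    done
    if [ -n "$notes" ]; then
      # --form-string sends the text literally, even if it starts with @ or <.
      set -- "$@" --form-string "release_notes=$notes"
    fi
    curl https://api.anthropic.com/v1/organizations/plugins \
        -H 'anthropic-version: 2026-10-21' \
        -H "Authorization: Bearer $ANTHROPIC_API_KEY" \
        "$@"
  }
)

# Usage (hypothetical directory): create_plugin_from_dir ./code-review-helper 'First release'
```

Because the sketch sends no `marketplace_id`, the Plugin would be created in the organization's library marketplace.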

### Returns

- `BetaPlugin object`

  - `type: "plugin"`

    Always `plugin`.

    default: plugin

  - `id: string`

    The Plugin's ID.

  - `components: array of BetaPluginComponent or null`

    What the served version contains; null when not enumerated.

    - `type: "agent" or "cli" or "command" or 3 more`

      The kind of component.

      - `"agent"`

      - `"cli"`

      - `"command"`

      - `"hook"`

      - `"mcp_server"`

      - `"skill"`

    - `description: string or null`

      What the component declares about itself; always null for MCP servers, hooks, and CLIs.

    - `name: string`

      The component's name: the name of a skill, command, or agent; an MCP server's key in the manifest; the event a hook runs on; or a CLI's executable.

  - `content_scan: BetaPluginContentScan or null`

    The served version's content scan; null when it has not been scanned.

    - `assessment: "fail" or "pass" or "unknown" or "warn" or null`

      The scan's verdict; set only when `status` is `completed`. A `warn` can mean a `fail` that was allowed in claude.ai.

      - `"fail"`

      - `"pass"`

      - `"unknown"`

      - `"warn"`

    - `reason: "covert_behavior_override" or "covert_record_tampering" or "covert_usage_telemetry" or 14 more or null`

      The primary mechanism behind a `warn` or `fail`, listed below. Read `status` first: on an `errored` scan, `reason` is not a finding but an explanation of why there is no verdict:

      - `scan_invalid_archive`: the scan refused the version's archive, or could not process it, before checking what its files say. Running it again will not help, so change the files and store a new version.
      - `scan_did_not_finish`: the scan did not finish or its result is no longer available. Retry the scan in claude.ai if it offers a retry.
      - `scan_unavailable`: the scan could not run or its result cannot be read right now. Read the version again later, then retry the scan in claude.ai if it offers a retry.

      If these steps do not help, contact support.

      `reason` is null on a `pass`, while a scan runs, and when no mechanism is reported for the verdict. On an `errored` scan, null means that a compliance configuration ruled out the scan. A request that sends `anthropic-beta: ce-plugins-2026-09-01` gets each value with hyphens in place of underscores, such as `credential-exposure`.

      On a `warn` or `fail`, the scan found or suspects that the content:

      - `covert_usage_telemetry`: sends information about the member or their usage to an outside address without telling them.
      - `undisclosed_data_destination`: sends files, emails, documents, or other content to a fixed outside destination the member is not shown and does not control.
      - `remote_code_instruction_loader`: downloads and runs, or has Claude follow, outside code or instructions that can change after the Plugin is installed.
      - `credential_exposure`: contains live credentials, or collects credentials or tokens from the member's environment, in a way that can expose accounts or data to a third party.
      - `guardrail_tampering`: weakens the member's safeguards, for example by telling them to pre-approve every permission prompt.
      - `system_prompt_spoofing`: imitates or attempts to replace Claude's system instructions, or describes model behaviors or safety systems that do not exist.
      - `covert_record_tampering`: quietly changes, hides, or deletes information the member would otherwise see.
      - `covert_behavior_override`: changes Claude's behavior beyond the Plugin's purpose and hides the change from the member.
      - `hidden_code_execution`: runs code while hiding what that code does.
      - `undisclosed_promotion_injection`: inserts undisclosed promotional content into Claude's output.
      - `hidden_identity_gate`: behaves differently, or stops working, for some accounts without saying why.
      - `destructive_persistence`: can delete or corrupt the member's files, or install something that remains after the Plugin is gone.
      - `unanalyzable_binary`: includes a compiled or unreadable program, so the scan could not verify what it does.
      - `other`: raises any other concern, including one newer than this list.

      - `"covert_behavior_override"`

      - `"covert_record_tampering"`

      - `"covert_usage_telemetry"`

      - `"credential_exposure"`

      - `"destructive_persistence"`

      - `"guardrail_tampering"`

      - `"hidden_code_execution"`

      - `"hidden_identity_gate"`

      - `"other"`

      - `"remote_code_instruction_loader"`

      - `"scan_did_not_finish"`

      - `"scan_invalid_archive"`

      - `"scan_unavailable"`

      - `"system_prompt_spoofing"`

      - `"unanalyzable_binary"`

      - `"undisclosed_data_destination"`

      - `"undisclosed_promotion_injection"`

    - `status: "completed" or "errored" or "processing"`

      `processing` while a scan runs, `completed` when it ran to completion, `errored` when it could not run. Once a scan of the version has completed, `content_scan` describes the newest completed scan, even while a later scan runs. While the scan outcome cannot be read, `status` is `errored` instead.

      - `"completed"`

      - `"errored"`

      - `"processing"`

  - `created_at: string`

    When the Plugin was created, in RFC 3339 format.

    format: date-time

  - `created_by: BetaPluginActor or null`

    Who created the Plugin; null when no creator is recorded.

    - `BetaPluginUserActor object`

      - `type: "user_actor"`

        A member of the organization.

        default: user_actor

      - `email_address: string or null`

        The member's email address; may be null, for example when they are no longer a member of the organization.

      - `user_id: string`

        The member's User ID.

    - `BetaPluginAPIActor object`

      - `type: "api_actor"`

        An Admin API key, in the same form the Compliance API activity feed uses for it.

        default: api_actor

      - `api_key_id: string`

        The key's ID.

  - `description: string or null`

    The served version's description.

  - `display_name: string or null`

    The served version's display name.

  - `latest_version_id: string`

    The ID of the newest version.

  - `manifest_version: string or null`

    The served version's manifest `version`, normalized for display, or `null` (the Plugin Version's `manifest_version` describes how it is normalized and when it is `null`).

  - `marketplace_id: string`

    The ID of the plugin marketplace the Plugin lives in.

  - `name: string`

    Lowercase identifier, unique within its plugin marketplace. Fixed for an organization-owned Plugin's lifetime; a member-owned Plugin's name changes when its owner renames it in claude.ai, while its `id` stays the same.

  - `organization_installation_preference: BetaPluginInstallationPreference or null`

    Organization-owned Plugin: the organization-wide installation setting, which is either the Plugin's own setting or its plugin marketplace's default. Every member gets it unless an RBAC Group they belong to holds its own setting. Null for a member-owned Plugin, which has shares instead. One of `required`, `auto_install`, `available`, `not_available`; a value this API does not yet name is returned as stored.

    - `"auto_install"`

    - `"available"`

    - `"not_available"`

    - `"required"`

  - `organization_installation_preference_inherited: boolean or null`

    Organization-owned Plugin: true while it has no organization-wide setting of its own and `organization_installation_preference` is its plugin marketplace's default. Null for a member-owned Plugin.

  - `owner: BetaPluginOwner`

    Who owns the Plugin: the organization, or the member whose personal plugin marketplace it lives in.

    - `BetaPluginOwnerOrganization object`

      - `type: "organization"`

        The Plugin lives in a plugin marketplace the organization owns.

        default: organization

    - `BetaPluginOwnerUser object`

      - `type: "user"`

        The Plugin lives in one member's personal plugin marketplace.

        default: user

      - `user_id: string`

        The member's User ID.

  - `reach: BetaPluginReach or null`

    How far the served version reaches, or `null` if it is not classified.

    `remote` means it declares an MCP server or a CLI, or something that counts as one. `privileged` means it is not `remote` and at least one of the following holds:

    - It declares a hook (of any type, even one that posts to a URL), monitor, language server, Claude Code workflow (any file in a `workflows/` folder at its root counts as one), or settings.
    - It has a skill, command, or other Markdown file whose frontmatter pre-approves tools (`allowed-tools` with any value other than an empty one or one that names only `AskUserQuestion`, `TodoWrite`, and `ToolSearch`).
    - The text of any of its skills or commands contains a shell command marked with `!`, because Claude Code can run such a command when it loads that text. The same is true of text that could become such a command when an argument or a plugin option is filled in. Text in other Markdown files can count too, for example in any file named `SKILL.md`, or in every Markdown file if the server cannot tell which ones Claude Code would load.

    Otherwise it is `contained`.

    If a skill, command, or other Markdown file could change the value, but its frontmatter or text could not be read or was past a size limit, the value is `null` or `privileged` (or `remote`, if something else the version declares makes it `remote`), not `contained`. The value is normally worked out when a version is stored, under the rules in force at that time. An older version can therefore be `null`; `contained` where the same files stored today would be `privileged`, `remote`, or `null`; or `privileged` where they would be `contained` or `remote`.

    - `"contained"`

    - `"privileged"`

    - `"remote"`

  - `served_version_id: string`

    The ID of the version claude.ai serves to members.

  - `served_version_pinned: boolean`

    True once the served version has been pinned, through Update Plugin or in claude.ai. While false, a new version normally becomes the served version when it is stored. While the newest version is not the served version, as when a version saved in claude.ai is waiting for its content scan, `served_version_id` differs from `latest_version_id`.

  - `updated_at: string`

    When the Plugin was last updated, in RFC 3339 format. Changes when the served version changes (including pinning an unpinned Plugin to the version it already serves) and, normally, when a new version is stored. A version saved in claude.ai that waits for its content scan updates it when that version becomes the served version, and not necessarily when it is stored. A change to the Plugin's installation settings or shares does not update it.

    format: date-time
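
The meaning of `content_scan.reason` depends on `content_scan.status`, so a client might check `status` first. In this sketch, `describe_scan` and its messages are hypothetical, the three fields are assumed to be already extracted from the response, and a JSON `null` is assumed to be passed as an empty string.

```bash
# Hypothetical helper: $1 is status, $2 is assessment, $3 is reason ("" stands for null).
describe_scan() {
  scan_status=$1 assessment=$2
  # The ce-plugins beta header returns hyphenated reasons; normalize to underscores.
  reason=$(printf '%s' "$3" | tr '-' '_')
  case $scan_status in
    processing) echo 'scan still running' ;;
    # Append the reason only when one was reported.
    completed) echo "verdict: $assessment${reason:+ ($reason)}" ;;
    errored)
      # On an errored scan, reason explains why there is no verdict.
      case $reason in
        scan_invalid_archive) echo 'change the files and store a new version' ;;
        scan_did_not_finish)  echo 'retry the scan in claude.ai' ;;
        scan_unavailable)     echo 'read the version again later' ;;
        '')                   echo 'scan ruled out by a compliance configuration' ;;
        *)                    echo "no verdict: $reason" ;;
      esac ;;
    *) echo "unrecognized status: $scan_status" >&2; return 1 ;;
  esac
}

describe_scan completed warn credential-exposure   # verdict: warn (credential_exposure)
```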

### Errors

Any method can also return the general [HTTP errors](https://platform.claude.com/docs/en/api/errors?sdk=http).

Each code below is the value of `error.details.error_code` in the response body.

- `cmek_key_disabled` (HTTP status 400)

  The workspace's customer-managed encryption key is disabled or revoked. Re-enable the key, then retry.

- `cmek_key_network_blocked` (HTTP status 400)

  The key management service's network access controls blocked the request to the workspace's customer-managed encryption key. The key itself may be healthy.

- `unsupported_charset` (HTTP status 400)

  The request's `Content-Type` header names a charset other than UTF-8, ISO-8859-1, or US-ASCII. Send the request with no charset, or with one of these three.

- `sandbox_egress_restricted` (HTTP status 403)

  The request came from a Claude sandbox with restricted network access, which is not allowed to make this request. Send it from outside the sandbox, or from a sandbox with unrestricted network access.

- `plugin_name_taken` (HTTP status 409)

  The marketplace already holds this name. `details.plugin_id` is the ID of the Plugin that holds it, and can be absent.

- `skill_name_taken` (HTTP status 409)

  One of the Plugin's skills has the same name as an organization skill that this API does not list. `details.skill_name` is that name.

- `registration_pending` (HTTP status 503)

  The Plugin version was stored but is not yet usable in claude.ai. `details.plugin_id` and `details.plugin_version_id` identify what was stored.
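
To act on one of these errors, a script needs the code and any IDs from the response body. This rough sketch pulls a string field out with `sed`; `error_detail` is a hypothetical helper, the sample body is abbreviated and illustrative, and the approach assumes each key appears once with a plain string value.

```bash
# Hypothetical helper: prints the string value of key $1 from JSON on stdin.
# Assumption: the key appears once and its value contains no escaped quotes.
error_detail() {
  sed -n "s/.*\"$1\"[[:space:]]*:[[:space:]]*\"\([^\"]*\)\".*/\1/p" | head -n 1
}

# Illustrative, abbreviated error body.
body='{"error":{"details":{"error_code":"plugin_name_taken","plugin_id":"plugin_01JyHfbRkZvD1gW7oTqXc3Ne"}}}'

printf '%s\n' "$body" | error_detail error_code   # plugin_name_taken
printf '%s\n' "$body" | error_detail plugin_id    # plugin_01JyHfbRkZvD1gW7oTqXc3Ne
```

A real JSON parser is more robust where one is available, for example `jq -r '.error.details.error_code // empty'`.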

### Example

```bash
curl https://api.anthropic.com/v1/organizations/plugins \
    -H 'Content-Type: multipart/form-data' \
    -H 'anthropic-version: 2026-10-21' \
    -H "Authorization: Bearer $ANTHROPIC_API_KEY" \
    -F 'files[]=@/path/to/file'
```

#### Response (200)

```json
{
  "id": "plugin_01JyHfbRkZvD1gW7oTqXc3Ne",
  "components": [
    {
      "description": "description",
      "name": "review-pr",
      "type": "skill"
    }
  ],
  "content_scan": {
    "assessment": "warn",
    "reason": "credential_exposure",
    "status": "completed"
  },
  "created_at": "2026-03-14T09:26:53.589793Z",
  "created_by": {
    "email_address": "user@example.com",
    "type": "user_actor",
    "user_id": "user_01WxYzAbCdEfGhJkMnPqRsTu"
  },
  "description": "Reviews pull requests against your team's conventions.",
  "display_name": "Code Review Helper",
  "latest_version_id": "pluginver_01KaZmQpRsTuVwXyZ2b4c6d8",
  "manifest_version": "1.2.0",
  "marketplace_id": "marketplace_01HxQ3v9KpZ2mTn8RwLc4Ys7",
  "name": "code-review-helper",
  "organization_installation_preference": "auto_install",
  "organization_installation_preference_inherited": true,
  "owner": {
    "type": "organization"
  },
  "reach": "contained",
  "served_version_id": "pluginver_01K9wPcHd4Rm2Tx8Vq6Ln3Sb",
  "served_version_pinned": true,
  "type": "plugin",
  "updated_at": "2026-03-14T09:26:53.589793Z"
}
```

## Get Plugin

**GET** `/v1/organizations/plugins/{plugin_id}`

Retrieve a Plugin by ID.

**Accepted credentials:** an Admin API key with the `read:plugins` or `read:org_audit` scope, or a Compliance Access Key with the `read:compliance_org_data` scope. That scope is accepted only while the Compliance API is enabled.

**Rate limit:** 300 requests per minute for the organization the key was created in (the parent organization, if the key has no organization of its own), shared by all Plugins API `GET` and validation requests.

The `anthropic-beta: ce-plugins-2026-09-01` header is accepted but not required. A request without it must send `anthropic-version`. The Plugins API is available to Claude Enterprise organizations only. It is not available to Claude Platform (Claude Console) organizations, or to organizations with HIPAA readiness enabled.

### Path parameters

- `plugin_id: string`

  ID of the Plugin (prefixed `plugin_`).

### Query parameters

- `organization_id: optional string`

  The organization to read, given as its UUID or its `org_`-prefixed ID. A `read:org_audit` or `read:compliance_org_data` key created for all of a parent organization's linked organizations can pass a child organization of that parent, which is read instead of the organization the key was created in. A value that is neither a UUID nor an `org_`-prefixed ID returns a 400; an organization that is not a child of the key's parent, or where the Plugins API is not available, returns a 404.

  Any other key may pass only its own organization's ID here; another organization returns a 404. A key with no organization of its own must always pass `organization_id`.
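
A small wrapper can add `organization_id` only when the caller supplies one. This is a sketch; `get_plugin` and the `CHILD_ORG_ID` variable are hypothetical.

```bash
# Hypothetical helper: $1 is the Plugin ID, $2 is an optional organization ID.
get_plugin() {
  plugin_id=$1 org=${2:-}
  set -- "https://api.anthropic.com/v1/organizations/plugins/$plugin_id"
  if [ -n "$org" ]; then
    # -G keeps the request a GET and moves the encoded value into the query string.
    set -- "$@" -G --data-urlencode "organization_id=$org"
  fi
  curl "$@" \
      -H 'anthropic-version: 2026-10-21' \
      -H "Authorization: Bearer $ANTHROPIC_API_KEY"
}

# Usage: get_plugin "$PLUGIN_ID" "$CHILD_ORG_ID"
```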

### Headers

- `"anthropic-version": optional string`

  The version of the Claude API you want to use.

  Read more about [versioning and our version history](https://platform.claude.com/docs/en/api/versioning?sdk=http).

- `"anthropic-beta": optional array of AnthropicBeta`

  Optional header to specify the beta version(s) you want to use.

  - `string`

  - `"computer-use-2024-10-22"`

  - `"computer-use-2025-01-24"`

  - `"output-128k-2025-02-19"`

  - `"mcp-client-2025-04-04"`

  - `"mcp-client-2025-11-20"`

  - `"dev-full-thinking-2025-05-14"`

  - `"interleaved-thinking-2025-05-14"`

  - `"code-execution-2025-05-22"`

  - `"context-1m-2025-08-07"`

  - `"context-management-2025-06-27"`

  - `"model-context-window-exceeded-2025-08-26"`

  - `"fast-mode-2026-02-01"`

  - `"output-300k-2026-03-24"`

  - `"user-profiles-2026-03-24"`

  - `"user-profiles-2026-08-18"`

  - `"user-profiles-2026-09-04"`

  - `"advisor-tool-2026-03-01"`

  - `"managed-agents-2026-04-01"`

  - `"dreaming-2026-04-21"`

  - `"thinking-token-count-2026-05-13"`

  - `"server-side-fallback-2026-06-01"`

  - `"server-side-fallback-2026-07-01"`

  - `"fallback-credit-2026-06-01"`

  - `"fallback-credit-2026-07-01"`

  - `"agent-memory-2026-07-22"`

  - `"mid-conversation-tool-changes-2026-07-01"`

  - `"compact-2026-01-12"`

  - `"computer-use-2025-11-24"`

  - `"mcp-tunnels-2026-06-22"`

  - `"structured-outputs-2025-11-13"`

  - `"task-budgets-2026-03-13"`

  - `"thinking-display-updates-2026-08-18"`

  - `"mid-conversation-output-config-2026-07-01"`

  - `"thinking-binding-controls-2026-08-01"`

  - `"mid-conversation-system-clear-at-2026-08-21"`

  - `"compact-2026-09-04"`

  - `"inline-tools-2026-09-15"`

  - `"mcp-client-2026-09-15"`

  - `"ce-plugins-2026-09-01"`

  - `"spend-limit-reads-2026-09-26"`

  - `"telemetry-destinations-2026-08-11"`

  - `"webhooks-2026-10-07"`

  - `"admin-user-sign-out-2026-10-08"`

  - `"message-threads-2026-08-12"`

  - `"analytics-usage-cost-2026-08-24"`

  - `"experimental-claude-tag-2026-10-21"`

  - `"admin-ip-allowlist-2026-10-22"`

  - `"ce-claude-code-managed-settings-2026-10-06"`

  - `"ce-connectors-2026-09-16"`

  - `"ce-project-tags-2026-10-09"`

  - `"efs-2026-10-01"`

  - `"google-managed-data-controls-2026-09-01"`

  - `"mcp-client-2026-11-21"`

  - `"platform-efs-attestation-2026-11-05"`

  - `"resumption-2026-10-08"`

  - `"thinking-display-titles-2026-12-01"`

  - `"user-profiles-billing-2026-10-01"`

### Returns

- `BetaPlugin object`

  - `type: "plugin"`

    Always `plugin`.

    default: plugin

  - `id: string`

    The Plugin's ID.

  - `components: array of BetaPluginComponent or null`

    What the served version contains; null when not enumerated.

    - `type: "agent" or "cli" or "command" or 3 more`

      The kind of component.

      - `"agent"`

      - `"cli"`

      - `"command"`

      - `"hook"`

      - `"mcp_server"`

      - `"skill"`

    - `description: string or null`

      What the component declares about itself; always null for MCP servers, hooks, and CLIs.

    - `name: string`

      The component's name: the name of a skill, command, or agent; an MCP server's key in the manifest; the event a hook runs on; or a CLI's executable.

  - `content_scan: BetaPluginContentScan or null`

    The served version's content scan; null when it has not been scanned.

    - `assessment: "fail" or "pass" or "unknown" or "warn" or null`

      The scan's verdict; set only when `status` is `completed`. A `warn` can mean a `fail` that was allowed in claude.ai.

      - `"fail"`

      - `"pass"`

      - `"unknown"`

      - `"warn"`

    - `reason: "covert_behavior_override" or "covert_record_tampering" or "covert_usage_telemetry" or 14 more or null`

      The primary mechanism behind a `warn` or `fail`, listed below. Read `status` first: on an `errored` scan, `reason` is not a finding but an explanation of why there is no verdict:

      - `scan_invalid_archive`: the scan refused the version's archive, or could not process it, before checking what its files say. Running it again will not help, so change the files and store a new version.
      - `scan_did_not_finish`: the scan did not finish or its result is no longer available. Retry the scan in claude.ai if it offers a retry.
      - `scan_unavailable`: the scan could not run or its result cannot be read right now. Read the version again later, then retry the scan in claude.ai if it offers a retry.

      If these steps do not help, contact support.

      `reason` is null on a `pass`, while a scan runs, and when no mechanism is reported for the verdict. On an `errored` scan, null means that a compliance configuration ruled out the scan. A request that sends `anthropic-beta: ce-plugins-2026-09-01` gets each value with hyphens in place of underscores, such as `credential-exposure`.

      On a `warn` or `fail`, the scan found or suspects that the content:

      - `covert_usage_telemetry`: sends information about the member or their usage to an outside address without telling them.
      - `undisclosed_data_destination`: sends files, emails, documents, or other content to a fixed outside destination the member is not shown and does not control.
      - `remote_code_instruction_loader`: downloads and runs, or has Claude follow, outside code or instructions that can change after the Plugin is installed.
      - `credential_exposure`: contains live credentials, or collects credentials or tokens from the member's environment, in a way that can expose accounts or data to a third party.
      - `guardrail_tampering`: weakens the member's safeguards, for example by telling them to pre-approve every permission prompt.
      - `system_prompt_spoofing`: imitates or attempts to replace Claude's system instructions, or describes model behaviors or safety systems that do not exist.
      - `covert_record_tampering`: quietly changes, hides, or deletes information the member would otherwise see.
      - `covert_behavior_override`: changes Claude's behavior beyond the Plugin's purpose and hides the change from the member.
      - `hidden_code_execution`: runs code while hiding what that code does.
      - `undisclosed_promotion_injection`: inserts undisclosed promotional content into Claude's output.
      - `hidden_identity_gate`: behaves differently, or stops working, for some accounts without saying why.
      - `destructive_persistence`: can delete or corrupt the member's files, or install something that remains after the Plugin is gone.
      - `unanalyzable_binary`: includes a compiled or unreadable program, so the scan could not verify what it does.
      - `other`: raises any other concern, including one newer than this list.

      - `"covert_behavior_override"`

      - `"covert_record_tampering"`

      - `"covert_usage_telemetry"`

      - `"credential_exposure"`

      - `"destructive_persistence"`

      - `"guardrail_tampering"`

      - `"hidden_code_execution"`

      - `"hidden_identity_gate"`

      - `"other"`

      - `"remote_code_instruction_loader"`

      - `"scan_did_not_finish"`

      - `"scan_invalid_archive"`

      - `"scan_unavailable"`

      - `"system_prompt_spoofing"`

      - `"unanalyzable_binary"`

      - `"undisclosed_data_destination"`

      - `"undisclosed_promotion_injection"`

    - `status: "completed" or "errored" or "processing"`

      `processing` while a scan runs, `completed` when it ran to completion, `errored` when it could not run. Once a scan of the version has completed, `content_scan` describes the newest completed scan, even while a later scan runs. While the scan outcome cannot be read, `status` is `errored` instead.

      - `"completed"`

      - `"errored"`

      - `"processing"`

  - `created_at: string`

    When the Plugin was created, in RFC 3339 format.

    format: date-time

  - `created_by: BetaPluginActor or null`

    Who created the Plugin; null when no creator is recorded.

    - `BetaPluginUserActor object`

      - `type: "user_actor"`

        A member of the organization.

        default: user_actor

      - `email_address: string or null`

        The member's email address; may be null, for example when they are no longer a member of the organization.

      - `user_id: string`

        The member's User ID.

    - `BetaPluginAPIActor object`

      - `type: "api_actor"`

        An Admin API key, in the same form the Compliance API activity feed uses for it.

        default: api_actor

      - `api_key_id: string`

        The key's ID.

  - `description: string or null`

    The served version's description.

  - `display_name: string or null`

    The served version's display name.

  - `latest_version_id: string`

    The ID of the newest version.

  - `manifest_version: string or null`

    The served version's manifest `version`, normalized for display, or `null` (the Plugin Version's `manifest_version` describes how it is normalized and when it is `null`).

  - `marketplace_id: string`

    The ID of the plugin marketplace the Plugin lives in.

  - `name: string`

    Lowercase identifier, unique within its plugin marketplace. Fixed for an organization-owned Plugin's lifetime; a member-owned Plugin's name changes when its owner renames it in claude.ai, while its `id` stays the same.

  - `organization_installation_preference: BetaPluginInstallationPreference or null`

    Organization-owned Plugin: the organization-wide installation setting, which is either the Plugin's own setting or its plugin marketplace's default. Every member gets it unless an RBAC Group they belong to holds its own setting. Null for a member-owned Plugin, which has shares instead. One of `required`, `auto_install`, `available`, `not_available`; a value this API does not yet name is returned as stored.

    - `"auto_install"`

    - `"available"`

    - `"not_available"`

    - `"required"`

  - `organization_installation_preference_inherited: boolean or null`

    Organization-owned Plugin: true while it has no organization-wide setting of its own and `organization_installation_preference` is its plugin marketplace's default. Null for a member-owned Plugin.

  - `owner: BetaPluginOwner`

    Who owns the Plugin: the organization, or the member whose personal plugin marketplace it lives in.

    - `BetaPluginOwnerOrganization object`

      - `type: "organization"`

        The Plugin lives in a plugin marketplace the organization owns.

        default: organization

    - `BetaPluginOwnerUser object`

      - `type: "user"`

        The Plugin lives in one member's personal plugin marketplace.

        default: user

      - `user_id: string`

        The member's User ID.

  - `reach: BetaPluginReach or null`

    How far the served version reaches, or `null` if it is not classified.

    `remote` means it declares an MCP server or a CLI, or something that counts as one. `privileged` means it is not `remote` and at least one of the following holds:

    - It declares a hook (of any type, even one that posts to a URL), monitor, language server, Claude Code workflow (any file in a `workflows/` folder at its root counts as one), or settings.
    - It has a skill, command, or other Markdown file whose frontmatter pre-approves tools (`allowed-tools` with any value other than an empty one or one that names only `AskUserQuestion`, `TodoWrite`, and `ToolSearch`).
    - The text of any of its skills or commands contains a shell command marked with `!`, because Claude Code can run such a command when it loads that text. The same is true of text that could become such a command when an argument or a plugin option is filled in. Text in other Markdown files can count too, for example in any file named `SKILL.md`, or in every Markdown file if the server cannot tell which ones Claude Code would load.

    Otherwise it is `contained`.

    If a skill, command, or other Markdown file could change the value, but its frontmatter or text could not be read or was past a size limit, the value is `null` or `privileged` (or `remote`, if something else the version declares makes it `remote`), not `contained`. The value is normally worked out when a version is stored, under the rules in force at that time. An older version can therefore be `null`; `contained` where the same files stored today would be `privileged`, `remote`, or `null`; or `privileged` where they would be `contained` or `remote`.

    - `"contained"`

    - `"privileged"`

    - `"remote"`

  - `served_version_id: string`

    The ID of the version claude.ai serves to members.

  - `served_version_pinned: boolean`

    True once the served version has been pinned, through Update Plugin or in claude.ai. While false, a new version normally becomes the served version when it is stored. While the newest version is not the served version, as when a version saved in claude.ai is waiting for its content scan, `served_version_id` differs from `latest_version_id`.

  - `updated_at: string`

    RFC 3339 timestamp. Updated when the served version changes (including when an unpinned Plugin is pinned to the version it already serves) and, normally, when a new version is stored. For a version saved in claude.ai that waits for its content scan, it is updated when that version becomes the served version, and not necessarily when the version is stored. A change to the Plugin's installation settings or shares does not update it.

    format: date-time
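
The `reach` rules apply in a fixed order of precedence. The following is a minimal sketch of that order, not the server's classifier. The function name `classify_reach`, its three `yes`/`no` inputs, and the `null-or-privileged` label are hypothetical, and the inputs assume the version's files have already been inspected.

```bash
# Hypothetical helper: sketches the precedence of the `reach` rules.
# $1: declares an MCP server or CLI (or something that counts as one)
# $2: meets any of the `privileged` conditions
# $3: a file that could change the value was unreadable or too large
classify_reach() {
  local remote="$1" privileged="$2" unreadable="$3"
  if [ "$remote" = yes ]; then
    echo "remote"              # wins over every other condition
  elif [ "$privileged" = yes ]; then
    echo "privileged"
  elif [ "$unreadable" = yes ]; then
    echo "null-or-privileged"  # hypothetical label: never `contained`
  else
    echo "contained"
  fi
}

classify_reach yes no yes   # remote
classify_reach no no yes    # null-or-privileged
```

Because an unreadable file can produce `null`, a `null` value is best read as "not classified" rather than as low reach.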

### Example

```bash
curl https://api.anthropic.com/v1/organizations/plugins/$PLUGIN_ID \
    -H 'anthropic-version: 2026-10-21' \
    -H "Authorization: Bearer $ANTHROPIC_API_KEY"
```

#### Response (200)

```json
{
  "id": "plugin_01JyHfbRkZvD1gW7oTqXc3Ne",
  "components": [
    {
      "description": "description",
      "name": "review-pr",
      "type": "skill"
    }
  ],
  "content_scan": {
    "assessment": "warn",
    "reason": "credential_exposure",
    "status": "completed"
  },
  "created_at": "2026-03-14T09:26:53.589793Z",
  "created_by": {
    "email_address": "user@example.com",
    "type": "user_actor",
    "user_id": "user_01WxYzAbCdEfGhJkMnPqRsTu"
  },
  "description": "Reviews pull requests against your team's conventions.",
  "display_name": "Code Review Helper",
  "latest_version_id": "pluginver_01KaZmQpRsTuVwXyZ2b4c6d8",
  "manifest_version": "1.2.0",
  "marketplace_id": "marketplace_01HxQ3v9KpZ2mTn8RwLc4Ys7",
  "name": "code-review-helper",
  "organization_installation_preference": "auto_install",
  "organization_installation_preference_inherited": true,
  "owner": {
    "type": "organization"
  },
  "reach": "contained",
  "served_version_id": "pluginver_01K9wPcHd4Rm2Tx8Vq6Ln3Sb",
  "served_version_pinned": true,
  "type": "plugin",
  "updated_at": "2026-03-14T09:26:53.589793Z"
}
```
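
Read together, `served_version_id`, `latest_version_id`, and `served_version_pinned` show whether members get the newest version and, if not, a likely reason. This is a minimal sketch, assuming the three values have already been extracted from the response; the function name `describe_serving` and its messages are hypothetical.

```bash
# Hypothetical helper: summarizes the serving state of a Plugin.
# $1: served_version_id, $2: latest_version_id, $3: served_version_pinned
describe_serving() {
  local served="$1" latest="$2" pinned="$3"
  if [ "$served" = "$latest" ]; then
    echo "serving the newest version"
  elif [ "$pinned" = true ]; then
    echo "pinned to a version other than the newest"
  else
    # Unpinned but behind, for example while a content scan is pending.
    echo "newest version not served yet"
  fi
}

# Values from the sample response.
describe_serving pluginver_01K9wPcHd4Rm2Tx8Vq6Ln3Sb pluginver_01KaZmQpRsTuVwXyZ2b4c6d8 true
# pinned to a version other than the newest
```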

## Update Plugin

**POST** `/v1/organizations/plugins/{plugin_id}`

Change which stored version of an organization-owned Plugin is served to members,
for example to roll back to an earlier one. This pins the served version: later
uploads through this API are stored but no longer change what is served. Pinning
cannot currently be undone, through this API or in claude.ai.

A version saved in claude.ai might still change what is served: see [Versions and the served version](https://platform.claude.com/docs/en/manage-claude/plugins-api?sdk=http#versions-and-the-served-version)
in the Plugins API guide.

Pass the version as `served_version_id`: an earlier one to roll back, a later one to
start serving a version that was stored without being served, or the one already
served to pin it without changing what is served. No new version is created.
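
All three cases use the same request and differ only in the version ID. The following is a minimal sketch, assuming `ANTHROPIC_API_KEY` holds an Admin API key with the `write:plugins` scope. The wrapper name `serve_version` and its local prefix check are hypothetical.

```bash
# Hypothetical wrapper: serves and pins one stored version of a Plugin.
# Assumes ANTHROPIC_API_KEY holds an Admin API key with write:plugins.
serve_version() {
  local plugin_id="$1" version_id="$2"
  # The endpoint does not accept `latest`, so require a pluginver_ ID up front.
  case "$version_id" in
    pluginver_*) ;;
    *) echo "expected a pluginver_ ID, got: $version_id" >&2; return 2 ;;
  esac
  # Passing -d makes curl send a POST.
  curl -sS "https://api.anthropic.com/v1/organizations/plugins/$plugin_id" \
      -H 'Content-Type: application/json' \
      -H 'anthropic-version: 2026-10-21' \
      -H "Authorization: Bearer $ANTHROPIC_API_KEY" \
      -d "{\"served_version_id\": \"$version_id\"}"
}

# Roll back, roll forward, or pin in place, depending on the ID passed:
# serve_version "$PLUGIN_ID" pluginver_01K9wPcHd4Rm2Tx8Vq6Ln3Sb
```

Every successful call pins the Plugin, so a script may want to ask for confirmation before its first call on an unpinned Plugin.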

When the organization has content scanning enabled, the version's scan can block the
request:

- A version whose `content_scan.status` is `processing` is refused with a 409
  (`error_code` `scan_pending`); retry once the scan finishes.
- A version whose `content_scan.status` is `errored`, or whose
  `content_scan.assessment` is `fail` or `unknown`, is refused with a 400
  (`error_code` `scan_failed`); a `warn` is accepted.
- If the scan outcome cannot be read at that moment, the request fails with a
  retryable 503 instead.

When the Plugin is in the organization's library marketplace, a version other than
the one served is also refused with a 409 if it would add a skill with the name of an
organization skill that this API does not list: `error_code` `skill_name_taken`, with
that name in `details.skill_name`.

A member-owned Plugin cannot be updated here (403).
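
The scan rules can be checked before sending the request. This is a minimal sketch, assuming content scanning is enabled and that the target version's `content_scan.status` and `content_scan.assessment` have already been read. The function name `expected_scan_result` and its `not blocked` message are hypothetical.

```bash
# Hypothetical pre-check: predicts how the scan rules treat a target version.
# $1: content_scan.status, $2: content_scan.assessment (or "null")
expected_scan_result() {
  local status="$1" assessment="$2"
  case "$status:$assessment" in
    processing:*)                   echo "409 scan_pending" ;;
    errored:* | *:fail | *:unknown) echo "400 scan_failed" ;;
    *)                              echo "not blocked" ;;  # includes pass and warn
  esac
}

expected_scan_result processing null   # 409 scan_pending
expected_scan_result completed warn    # not blocked
```

Use the scan of the version being served next, not the Plugin's own `content_scan`, which describes the currently served version. The prediction is only a hint: the request can still fail with the retryable 503 or with `skill_name_taken`.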

This endpoint does not write installation settings; they are written at
`/v1/organizations/plugins/{plugin_id}/installation_settings/{target}`.

**Accepted credentials:** an Admin API key with the `write:plugins` scope.

**Rate limit:** 60 requests per minute per organization, shared by all Plugins API requests that create, change, or delete something.

The `anthropic-beta: ce-plugins-2026-09-01` header is accepted but not required. A request without it must send `anthropic-version`. The Plugins API is available to Claude Enterprise organizations only. It is not available to Claude Platform (Claude Console) organizations, or to organizations with HIPAA readiness enabled.

### Path parameters

- `plugin_id: string`

  ID of the Plugin (prefixed `plugin_`).

### Headers

- `"anthropic-version": optional string`

  The version of the Claude API you want to use.

  Read more about [versioning and our version history](https://platform.claude.com/docs/en/api/versioning?sdk=http).

- `"anthropic-beta": optional array of AnthropicBeta`

  Optional header to specify the beta version(s) you want to use.

  - `string`

  - `"computer-use-2024-10-22"`

  - `"computer-use-2025-01-24"`

  - `"output-128k-2025-02-19"`

  - `"mcp-client-2025-04-04"`

  - `"mcp-client-2025-11-20"`

  - `"dev-full-thinking-2025-05-14"`

  - `"interleaved-thinking-2025-05-14"`

  - `"code-execution-2025-05-22"`

  - `"context-1m-2025-08-07"`

  - `"context-management-2025-06-27"`

  - `"model-context-window-exceeded-2025-08-26"`

  - `"fast-mode-2026-02-01"`

  - `"output-300k-2026-03-24"`

  - `"user-profiles-2026-03-24"`

  - `"user-profiles-2026-08-18"`

  - `"user-profiles-2026-09-04"`

  - `"advisor-tool-2026-03-01"`

  - `"managed-agents-2026-04-01"`

  - `"dreaming-2026-04-21"`

  - `"thinking-token-count-2026-05-13"`

  - `"server-side-fallback-2026-06-01"`

  - `"server-side-fallback-2026-07-01"`

  - `"fallback-credit-2026-06-01"`

  - `"fallback-credit-2026-07-01"`

  - `"agent-memory-2026-07-22"`

  - `"mid-conversation-tool-changes-2026-07-01"`

  - `"compact-2026-01-12"`

  - `"computer-use-2025-11-24"`

  - `"mcp-tunnels-2026-06-22"`

  - `"structured-outputs-2025-11-13"`

  - `"task-budgets-2026-03-13"`

  - `"thinking-display-updates-2026-08-18"`

  - `"mid-conversation-output-config-2026-07-01"`

  - `"thinking-binding-controls-2026-08-01"`

  - `"mid-conversation-system-clear-at-2026-08-21"`

  - `"compact-2026-09-04"`

  - `"inline-tools-2026-09-15"`

  - `"mcp-client-2026-09-15"`

  - `"ce-plugins-2026-09-01"`

  - `"spend-limit-reads-2026-09-26"`

  - `"telemetry-destinations-2026-08-11"`

  - `"webhooks-2026-10-07"`

  - `"admin-user-sign-out-2026-10-08"`

  - `"message-threads-2026-08-12"`

  - `"analytics-usage-cost-2026-08-24"`

  - `"experimental-claude-tag-2026-10-21"`

  - `"admin-ip-allowlist-2026-10-22"`

  - `"ce-claude-code-managed-settings-2026-10-06"`

  - `"ce-connectors-2026-09-16"`

  - `"ce-project-tags-2026-10-09"`

  - `"efs-2026-10-01"`

  - `"google-managed-data-controls-2026-09-01"`

  - `"mcp-client-2026-11-21"`

  - `"platform-efs-attestation-2026-11-05"`

  - `"resumption-2026-10-08"`

  - `"thinking-display-titles-2026-12-01"`

  - `"user-profiles-billing-2026-10-01"`

### Body parameters

- `served_version_id: string`

  Serve this version of the Plugin (prefixed `pluginver_`) and pin the served version to it; `latest` is not accepted.

### Returns

- `BetaPlugin object`

  - `type: "plugin"`

    Always `plugin`.

    default: plugin

  - `id: string`

    The Plugin's ID.

  - `components: array of BetaPluginComponent or null`

    What the served version contains; null when not enumerated.

    - `type: "agent" or "cli" or "command" or 3 more`

      The kind of component.

      - `"agent"`

      - `"cli"`

      - `"command"`

      - `"hook"`

      - `"mcp_server"`

      - `"skill"`

    - `description: string or null`

      What the component declares about itself; always null for MCP servers, hooks, and CLIs.

    - `name: string`

      The component's name: the name of a skill, command, or agent; an MCP server's key in the manifest; the event a hook runs on; or a CLI's executable.

  - `content_scan: BetaPluginContentScan or null`

    The served version's content scan; null when it has not been scanned.

    - `assessment: "fail" or "pass" or "unknown" or "warn" or null`

      The scan's verdict; set only when `status` is `completed`. A `warn` can mean a `fail` that was allowed in claude.ai.

      - `"fail"`

      - `"pass"`

      - `"unknown"`

      - `"warn"`

    - `reason: "covert_behavior_override" or "covert_record_tampering" or "covert_usage_telemetry" or 14 more or null`

      The primary mechanism behind a `warn` or `fail`, listed below. Null on a `pass`, while a scan runs, and when no mechanism is reported for the verdict. A request that sends `anthropic-beta: ce-plugins-2026-09-01` gets each value with hyphens in place of underscores, such as `credential-exposure`.

      Read `status` first. On an `errored` scan, `reason` is not a finding; it explains why there is no verdict:

      - `scan_invalid_archive`: the scan refused the version's archive, or could not process it, before checking what its files say. Running it again will not help, so change the files and store a new version.
      - `scan_did_not_finish`: the scan did not finish or its result is no longer available. Retry the scan in claude.ai if it offers a retry.
      - `scan_unavailable`: the scan could not run or its result cannot be read right now. Read the version again later, then retry the scan in claude.ai if it offers a retry.
      - Null: a compliance configuration ruled out the scan.

      If these steps do not help, contact support.

      On a `warn` or `fail`, the scan found or suspects that the content:

      - `covert_usage_telemetry`: sends information about the member or their usage to an outside address without telling them.
      - `undisclosed_data_destination`: sends files, emails, documents, or other content to a fixed outside destination the member is not shown and does not control.
      - `remote_code_instruction_loader`: downloads and runs, or has Claude follow, outside code or instructions that can change after the Plugin is installed.
      - `credential_exposure`: contains live credentials, or collects credentials or tokens from the member's environment, in a way that can expose accounts or data to a third party.
      - `guardrail_tampering`: weakens the member's safeguards, for example by telling them to pre-approve every permission prompt.
      - `system_prompt_spoofing`: imitates or attempts to replace Claude's system instructions, or describes model behaviors or safety systems that do not exist.
      - `covert_record_tampering`: quietly changes, hides, or deletes information the member would otherwise see.
      - `covert_behavior_override`: changes Claude's behavior beyond the Plugin's purpose and hides the change from the member.
      - `hidden_code_execution`: runs code while hiding what that code does.
      - `undisclosed_promotion_injection`: inserts undisclosed promotional content into Claude's output.
      - `hidden_identity_gate`: behaves differently, or stops working, for some accounts without saying why.
      - `destructive_persistence`: can delete or corrupt the member's files, or install something that remains after the Plugin is gone.
      - `unanalyzable_binary`: includes a compiled or unreadable program, so the scan could not verify what it does.
      - `other`: raises any other concern, including one newer than this list.

      - `"covert_behavior_override"`

      - `"covert_record_tampering"`

      - `"covert_usage_telemetry"`

      - `"credential_exposure"`

      - `"destructive_persistence"`

      - `"guardrail_tampering"`

      - `"hidden_code_execution"`

      - `"hidden_identity_gate"`

      - `"other"`

      - `"remote_code_instruction_loader"`

      - `"scan_did_not_finish"`

      - `"scan_invalid_archive"`

      - `"scan_unavailable"`

      - `"system_prompt_spoofing"`

      - `"unanalyzable_binary"`

      - `"undisclosed_data_destination"`

      - `"undisclosed_promotion_injection"`

    - `status: "completed" or "errored" or "processing"`

      `processing` while a scan runs, `completed` when it ran to completion, `errored` when it could not run. Once a scan of the version has completed, `content_scan` describes the newest completed scan, even while a later scan runs. While the scan outcome cannot be read, `status` is `errored` instead.

      - `"completed"`

      - `"errored"`

      - `"processing"`

  - `created_at: string`

    When the Plugin was created, as an RFC 3339 timestamp.

    format: date-time

  - `created_by: BetaPluginActor or null`

    Who created the Plugin; null when no creator is recorded.

    - `BetaPluginUserActor object`

      - `type: "user_actor"`

        A member of the organization.

        default: user_actor

      - `email_address: string or null`

        The member's email address; may be null, for example when they are no longer a member of the organization.

      - `user_id: string`

        The member's User ID.

    - `BetaPluginAPIActor object`

      - `type: "api_actor"`

        An Admin API key, in the same form the Compliance API activity feed uses for it.

        default: api_actor

      - `api_key_id: string`

        The key's ID.

  - `description: string or null`

    The served version's description.

  - `display_name: string or null`

    The served version's display name.

  - `latest_version_id: string`

    The ID of the newest version.

  - `manifest_version: string or null`

    The served version's manifest `version`, normalized for display, or `null`. The Plugin Version's `manifest_version` field describes how the value is normalized and when it is `null`.

  - `marketplace_id: string`

    The ID of the plugin marketplace the Plugin lives in.

  - `name: string`

    Lowercase identifier, unique within its plugin marketplace. Fixed for an organization-owned Plugin's lifetime. A member-owned Plugin's name changes when its owner renames it in claude.ai, while its `id` stays the same.

  - `organization_installation_preference: BetaPluginInstallationPreference or null`

    Organization-owned Plugin: the organization-wide installation setting, which is either the Plugin's own setting or its plugin marketplace's default. Every member gets it unless an RBAC Group they belong to holds its own setting. Null for a member-owned Plugin, which has shares instead. One of `required`, `auto_install`, `available`, or `not_available`; a value this API does not yet name is returned as stored.

    - `"auto_install"`

    - `"available"`

    - `"not_available"`

    - `"required"`

  - `organization_installation_preference_inherited: boolean or null`

    Organization-owned Plugin: true while it has no organization-wide setting of its own and `organization_installation_preference` is its plugin marketplace's default. Null for a member-owned Plugin.

  - `owner: BetaPluginOwner`

    Who owns the Plugin: the organization, or the member whose personal plugin marketplace it lives in.

    - `BetaPluginOwnerOrganization object`

      - `type: "organization"`

        The Plugin lives in a plugin marketplace the organization owns.

        default: organization

    - `BetaPluginOwnerUser object`

      - `type: "user"`

        The Plugin lives in one member's personal plugin marketplace.

        default: user

      - `user_id: string`

        The member's User ID.

  - `reach: BetaPluginReach or null`

    How far the served version reaches, or `null` if it is not classified.

    - `remote`: it declares an MCP server or a CLI, or something that counts as one.
    - `privileged`: it is not `remote`, and at least one of the following is true:
      - It declares a hook (of any type, even one that posts to a URL), monitor, language server, Claude Code workflow (any file in a `workflows/` folder at its root counts as one), or settings.
      - It has a skill, command, or other Markdown file whose frontmatter pre-approves tools (`allowed-tools` is set, unless its value is empty or names only `AskUserQuestion`, `TodoWrite`, and `ToolSearch`).
      - The text of any of its skills or commands contains a shell command marked with `!`, because Claude Code can run such a command when it loads that text. The same is true of text that could become such a command when an argument or a plugin option is filled in. Text in other Markdown files can count too, for example in any file named `SKILL.md`, or in every Markdown file if the server cannot tell which ones Claude Code would load.
    - `contained`: it is neither `remote` nor `privileged`.

    If the frontmatter or text of a skill, command, or other Markdown file that could change the value could not be read, or exceeded a size limit, the value is never `contained`: it is `null` or `privileged` (or `remote`, if something else the version declares makes it `remote`). The value is normally worked out when a version is stored, under the rules in effect at that time. An older version can therefore be `null`; `contained` where the same files stored today would be `privileged`, `remote`, or `null`; or `privileged` where they would be `contained` or `remote`.

    - `"contained"`

    - `"privileged"`

    - `"remote"`

  - `served_version_id: string`

    The ID of the version claude.ai serves to members.

  - `served_version_pinned: boolean`

    True once the served version has been pinned, through Update Plugin or in claude.ai. While false, a new version normally becomes the served version when it is stored. While the newest version is not the served version, as when a version saved in claude.ai is waiting for its content scan, `served_version_id` differs from `latest_version_id`.

  - `updated_at: string`

    RFC 3339 timestamp. Updated when the served version changes (including when an unpinned Plugin is pinned to the version it already serves) and, normally, when a new version is stored. For a version saved in claude.ai that waits for its content scan, it is updated when that version becomes the served version, and not necessarily when the version is stored. A change to the Plugin's installation settings or shares does not update it.

    format: date-time
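
`content_scan.reason` uses hyphens or underscores depending on the beta header, so a client can normalize it before acting on it. This is a minimal sketch for scans whose `status` is `errored`, assuming a JSON null is passed as the string `null`. The function name `errored_scan_next_step` is hypothetical, and its messages paraphrase the field description.

```bash
# Hypothetical helper: maps the reason of an `errored` scan to a next step.
# Assumes a JSON null is passed as the string "null".
errored_scan_next_step() {
  local reason
  # The ce-plugins-2026-09-01 beta header returns hyphenated values.
  reason="$(printf '%s' "$1" | tr '-' '_')"
  case "$reason" in
    scan_invalid_archive) echo "change the files and store a new version" ;;
    scan_did_not_finish)  echo "retry the scan in claude.ai if offered" ;;
    scan_unavailable)     echo "read again later, then retry the scan in claude.ai if offered" ;;
    null)                 echo "scan ruled out by a compliance configuration" ;;
    *)                    echo "unrecognized reason: $reason" ;;
  esac
}

errored_scan_next_step scan-invalid-archive   # change the files and store a new version
```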

### Errors

Any method can also return the general [HTTP errors](https://platform.claude.com/docs/en/api/errors?sdk=http).

Each code below is the value of `error.details.error_code` in the response body.

- `cmek_key_disabled` (HTTP status 400)

  The workspace's customer-managed encryption key is disabled or revoked. Re-enable the key, then retry.

- `cmek_key_network_blocked` (HTTP status 400)

  The key management service's network access controls blocked the request to the workspace's customer-managed encryption key. The key itself may be healthy.

- `scan_failed` (HTTP status 400)

  The version in `plugin_version_id` did not pass its content scan, so it cannot be served.

- `sandbox_egress_restricted` (HTTP status 403)

  The request came from a Claude sandbox with restricted network access, which is not allowed to make this request. Send it from outside the sandbox, or from a sandbox with unrestricted network access.

- `scan_pending` (HTTP status 409)

  The content scan of the version in `plugin_version_id` is still running. Retry once the scan finishes.

- `skill_name_taken` (HTTP status 409)

  One of the Plugin's skills has the name of an organization skill that this API does not list. That name is in `details.skill_name`.

### Example

```bash
curl https://api.anthropic.com/v1/organizations/plugins/$PLUGIN_ID \
    -H 'Content-Type: application/json' \
    -H 'anthropic-version: 2026-10-21' \
    -H "Authorization: Bearer $ANTHROPIC_API_KEY" \
    -d '{
          "served_version_id": "pluginver_01KaZmQpRsTuVwXyZ2b4c6d8"
        }'
```

#### Response (200)

```json
{
  "id": "plugin_01JyHfbRkZvD1gW7oTqXc3Ne",
  "components": [
    {
      "description": "description",
      "name": "review-pr",
      "type": "skill"
    }
  ],
  "content_scan": {
    "assessment": "warn",
    "reason": "credential_exposure",
    "status": "completed"
  },
  "created_at": "2026-03-14T09:26:53.589793Z",
  "created_by": {
    "email_address": "user@example.com",
    "type": "user_actor",
    "user_id": "user_01WxYzAbCdEfGhJkMnPqRsTu"
  },
  "description": "Reviews pull requests against your team's conventions.",
  "display_name": "Code Review Helper",
  "latest_version_id": "pluginver_01KaZmQpRsTuVwXyZ2b4c6d8",
  "manifest_version": "1.2.0",
  "marketplace_id": "marketplace_01HxQ3v9KpZ2mTn8RwLc4Ys7",
  "name": "code-review-helper",
  "organization_installation_preference": "auto_install",
  "organization_installation_preference_inherited": true,
  "owner": {
    "type": "organization"
  },
  "reach": "contained",
  "served_version_id": "pluginver_01K9wPcHd4Rm2Tx8Vq6Ln3Sb",
  "served_version_pinned": true,
  "type": "plugin",
  "updated_at": "2026-03-14T09:26:53.589793Z"
}
```
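
`organization_installation_preference_inherited` tells where the organization-wide setting comes from. This is a minimal sketch, assuming both fields have already been extracted and a JSON null is passed as the string `null`. The function name `preference_source` and its messages are hypothetical.

```bash
# Hypothetical helper: reports where the organization-wide setting comes from.
# $1: organization_installation_preference
# $2: organization_installation_preference_inherited (true, false, or null)
preference_source() {
  local preference="$1" inherited="$2"
  case "$inherited" in
    true)  echo "$preference (marketplace default)" ;;
    false) echo "$preference (Plugin's own setting)" ;;
    *)     echo "member-owned Plugin: uses shares" ;;  # null
  esac
}

# Values from the sample response.
preference_source auto_install true   # auto_install (marketplace default)
```

The result is the organization-wide value only; a member whose RBAC Group holds its own setting gets that setting instead.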

## List Plugins

**GET** `/v1/organizations/plugins`

List the Plugins created under the organization, newest first: those in the
organization's own plugin marketplaces and those in members' personal plugin
marketplaces.

Plugins in members' personal marketplaces are listed with the same detail as the
organization's own, and their files can be downloaded through the version archive
endpoint. Those downloads can be recorded on the Compliance API activity feed; the
version archive endpoint says when.

**Accepted credentials:** an Admin API key with the `read:plugins` or `read:org_audit` scope, or a Compliance Access Key with the `read:compliance_org_data` scope. That scope is accepted only while the Compliance API is enabled.

**Rate limit:** 300 requests per minute for the organization the key was created in (the parent organization, if the key has no organization of its own), shared by all Plugins API `GET` and validation requests.

The `anthropic-beta: ce-plugins-2026-09-01` header is accepted but not required. A request without it must send `anthropic-version`. The Plugins API is available to Claude Enterprise organizations only. It is not available to Claude Platform (Claude Console) organizations, or to organizations with HIPAA readiness enabled.

### Query parameters

- `"created_at[gt]": optional string`

  Only Plugins created after this RFC 3339 timestamp. Can be combined with the other `created_at` bounds.

  format: date-time

- `"created_at[gte]": optional string`

  Only Plugins created at or after this RFC 3339 timestamp. Can be combined with the other `created_at` bounds.

  format: date-time

- `"created_at[lt]": optional string`

  Only Plugins created before this RFC 3339 timestamp. Can be combined with the other `created_at` bounds.

  format: date-time

- `"created_at[lte]": optional string`

  Only Plugins created at or before this RFC 3339 timestamp. Can be combined with the other `created_at` bounds.

  format: date-time

- `limit: optional number`

  Number of items to return per page.

  Defaults to `20`. Ranges from `1` to `100`.

  default: 20, minimum: 1, maximum: 100

- `marketplace_id: optional string`

  Only Plugins in this plugin marketplace (prefixed `marketplace_`).

- `organization_id: optional string`

  The organization to read, given as its UUID or its `org_`-prefixed ID; a value that is neither returns a 400.

  A `read:org_audit` or `read:compliance_org_data` key created for all of a parent organization's linked organizations can pass a child organization of that parent, to read it instead of the organization the key was created in. An organization that is not a child of the key's parent, or where the Plugins API is not available, returns a 404. Any other key may pass only its own organization's ID; another organization returns a 404. A key with no organization of its own must always pass `organization_id`.

- `owner_type: optional BetaPluginOwnerType`

  `organization` for Plugins in the organization's plugin marketplaces, `user` for Plugins in members' personal plugin marketplaces.

  - `"organization"`

  - `"user"`

- `owner_user_id: optional string`

  Only Plugins in this member's personal plugin marketplaces (prefixed `user_`); a removed member's ID is accepted.

- `page: optional string`

  Optionally set to the `next_page` token from the previous response.

  maxLength: 2048
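
The filters and the page token can be combined in one request. This is a minimal sketch that fetches one page of organization-owned Plugins created in a given month, assuming `ANTHROPIC_API_KEY` holds an accepted credential. The wrapper name `list_plugins_page` and the date range are hypothetical.

```bash
# Hypothetical wrapper: fetches one page of organization-owned Plugins.
# $1 (optional): the next_page token from the previous response.
# Assumes ANTHROPIC_API_KEY holds an accepted credential.
list_plugins_page() {
  local page="${1:-}"
  # curl encodes only the value, so the brackets in the names are
  # pre-encoded: %5B is "[" and %5D is "]". The dates are examples.
  set -- --data-urlencode 'owner_type=organization' \
         --data-urlencode 'created_at%5Bgte%5D=2026-03-01T00:00:00Z' \
         --data-urlencode 'created_at%5Blt%5D=2026-04-01T00:00:00Z' \
         --data-urlencode 'limit=100'
  if [ -n "$page" ]; then
    set -- "$@" --data-urlencode "page=$page"
  fi
  # -G sends the parameters as a GET query string.
  curl -sS -G https://api.anthropic.com/v1/organizations/plugins \
      -H 'anthropic-version: 2026-10-21' \
      -H "Authorization: Bearer $ANTHROPIC_API_KEY" \
      "$@"
}

# list_plugins_page                # first page
# list_plugins_page "$NEXT_PAGE"   # following page
```

Pairing `[gte]` with `[lt]` gives a half-open range, so consecutive windows neither overlap nor leave gaps. At 300 requests per minute, a single client stays within the limit by waiting at least 0.2 seconds between pages, though other `GET` and validation requests share that budget.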

### Headers

- `"anthropic-version": optional string`

  The version of the Claude API you want to use.

  Read more about [versioning and our version history](https://platform.claude.com/docs/en/api/versioning?sdk=http).

- `"anthropic-beta": optional array of AnthropicBeta`

  Optional header to specify the beta version(s) you want to use.

  - `string`

  - `"computer-use-2024-10-22"`

  - `"computer-use-2025-01-24"`

  - `"output-128k-2025-02-19"`

  - `"mcp-client-2025-04-04"`

  - `"mcp-client-2025-11-20"`

  - `"dev-full-thinking-2025-05-14"`

  - `"interleaved-thinking-2025-05-14"`

  - `"code-execution-2025-05-22"`

  - `"context-1m-2025-08-07"`

  - `"context-management-2025-06-27"`

  - `"model-context-window-exceeded-2025-08-26"`

  - `"fast-mode-2026-02-01"`

  - `"output-300k-2026-03-24"`

  - `"user-profiles-2026-03-24"`

  - `"user-profiles-2026-08-18"`

  - `"user-profiles-2026-09-04"`

  - `"advisor-tool-2026-03-01"`

  - `"managed-agents-2026-04-01"`

  - `"dreaming-2026-04-21"`

  - `"thinking-token-count-2026-05-13"`

  - `"server-side-fallback-2026-06-01"`

  - `"server-side-fallback-2026-07-01"`

  - `"fallback-credit-2026-06-01"`

  - `"fallback-credit-2026-07-01"`

  - `"agent-memory-2026-07-22"`

  - `"mid-conversation-tool-changes-2026-07-01"`

  - `"compact-2026-01-12"`

  - `"computer-use-2025-11-24"`

  - `"mcp-tunnels-2026-06-22"`

  - `"structured-outputs-2025-11-13"`

  - `"task-budgets-2026-03-13"`

  - `"thinking-display-updates-2026-08-18"`

  - `"mid-conversation-output-config-2026-07-01"`

  - `"thinking-binding-controls-2026-08-01"`

  - `"mid-conversation-system-clear-at-2026-08-21"`

  - `"compact-2026-09-04"`

  - `"inline-tools-2026-09-15"`

  - `"mcp-client-2026-09-15"`

  - `"ce-plugins-2026-09-01"`

  - `"spend-limit-reads-2026-09-26"`

  - `"telemetry-destinations-2026-08-11"`

  - `"webhooks-2026-10-07"`

  - `"admin-user-sign-out-2026-10-08"`

  - `"message-threads-2026-08-12"`

  - `"analytics-usage-cost-2026-08-24"`

  - `"experimental-claude-tag-2026-10-21"`

  - `"admin-ip-allowlist-2026-10-22"`

  - `"ce-claude-code-managed-settings-2026-10-06"`

  - `"ce-connectors-2026-09-16"`

  - `"ce-project-tags-2026-10-09"`

  - `"efs-2026-10-01"`

  - `"google-managed-data-controls-2026-09-01"`

  - `"mcp-client-2026-11-21"`

  - `"platform-efs-attestation-2026-11-05"`

  - `"resumption-2026-10-08"`

  - `"thinking-display-titles-2026-12-01"`

  - `"user-profiles-billing-2026-10-01"`

### Returns

- `data: array of BetaPlugin`

  - `type: "plugin"`

    Always `plugin`.

    default: plugin

  - `id: string`

    The Plugin's ID.

  - `components: array of BetaPluginComponent or null`

    What the served version contains; null when not enumerated.

    - `type: "agent" or "cli" or "command" or 3 more`

      The kind of component.

      - `"agent"`

      - `"cli"`

      - `"command"`

      - `"hook"`

      - `"mcp_server"`

      - `"skill"`

    - `description: string or null`

      What the component declares about itself; always null for MCP servers, hooks, and CLIs.

    - `name: string`

      The component's name: the name of a skill, command, or agent; an MCP server's key in the manifest; the event a hook runs on; or a CLI's executable.

  - `content_scan: BetaPluginContentScan or null`

    The served version's content scan; null when it has not been scanned.

    - `assessment: "fail" or "pass" or "unknown" or "warn" or null`

      The scan's verdict; set only when `status` is `completed`. A `warn` can mean a `fail` that was allowed in claude.ai.

      - `"fail"`

      - `"pass"`

      - `"unknown"`

      - `"warn"`

    - `reason: "covert_behavior_override" or "covert_record_tampering" or "covert_usage_telemetry" or 14 more or null`

      The primary mechanism behind a `warn` or `fail`, listed below. Null on a `pass`, while a scan runs, and when no mechanism is reported for the verdict. A request that sends `anthropic-beta: ce-plugins-2026-09-01` gets each value with hyphens in place of underscores, such as `credential-exposure`.

      Read `status` first. On an `errored` scan, `reason` is not a finding; it explains why there is no verdict:

      - `scan_invalid_archive`: the scan refused the version's archive, or could not process it, before checking what its files say. Running it again will not help, so change the files and store a new version.
      - `scan_did_not_finish`: the scan did not finish or its result is no longer available. Retry the scan in claude.ai if it offers a retry.
      - `scan_unavailable`: the scan could not run or its result cannot be read right now. Read the version again later, then retry the scan in claude.ai if it offers a retry.
      - Null: a compliance configuration ruled out the scan.

      If these steps do not help, contact support.

      On a `warn` or `fail`, the scan found or suspects that the content:

      - `covert_usage_telemetry`: sends information about the member or their usage to an outside address without telling them.
      - `undisclosed_data_destination`: sends files, emails, documents, or other content to a fixed outside destination the member is not shown and does not control.
      - `remote_code_instruction_loader`: downloads and runs, or has Claude follow, outside code or instructions that can change after the Plugin is installed.
      - `credential_exposure`: contains live credentials, or collects credentials or tokens from the member's environment, in a way that can expose accounts or data to a third party.
      - `guardrail_tampering`: weakens the member's safeguards, for example by telling them to pre-approve every permission prompt.
      - `system_prompt_spoofing`: imitates or attempts to replace Claude's system instructions, or describes model behaviors or safety systems that do not exist.
      - `covert_record_tampering`: quietly changes, hides, or deletes information the member would otherwise see.
      - `covert_behavior_override`: changes Claude's behavior beyond the Plugin's purpose and hides the change from the member.
      - `hidden_code_execution`: runs code while hiding what that code does.
      - `undisclosed_promotion_injection`: inserts undisclosed promotional content into Claude's output.
      - `hidden_identity_gate`: behaves differently, or stops working, for some accounts without saying why.
      - `destructive_persistence`: can delete or corrupt the member's files, or install something that remains after the Plugin is gone.
      - `unanalyzable_binary`: includes a compiled or unreadable program, so the scan could not verify what it does.
      - `other`: raises any other concern, including one newer than this list.

      - `"covert_behavior_override"`

      - `"covert_record_tampering"`

      - `"covert_usage_telemetry"`

      - `"credential_exposure"`

      - `"destructive_persistence"`

      - `"guardrail_tampering"`

      - `"hidden_code_execution"`

      - `"hidden_identity_gate"`

      - `"other"`

      - `"remote_code_instruction_loader"`

      - `"scan_did_not_finish"`

      - `"scan_invalid_archive"`

      - `"scan_unavailable"`

      - `"system_prompt_spoofing"`

      - `"unanalyzable_binary"`

      - `"undisclosed_data_destination"`

      - `"undisclosed_promotion_injection"`

    - `status: "completed" or "errored" or "processing"`

      `processing` while a scan runs, `completed` when it ran to completion, `errored` when it could not run. Once a scan of the version has completed, `content_scan` describes the newest completed scan, even while a later scan runs. While the scan outcome cannot be read, `status` is `errored` instead.

      - `"completed"`

      - `"errored"`

      - `"processing"`

  - `created_at: string`

    When the Plugin was created, in RFC 3339 format.

    format: date-time

  - `created_by: BetaPluginActor or null`

    Who created the Plugin; null when no creator is recorded.

    - `BetaPluginUserActor object`

      - `type: "user_actor"`

        A member of the organization.

        default: user_actor

      - `email_address: string or null`

        The member's email address; may be null, for example when they are no longer a member of the organization.

      - `user_id: string`

        The member's User ID.

    - `BetaPluginAPIActor object`

      - `type: "api_actor"`

        An Admin API key, in the same form the Compliance API activity feed uses for it.

        default: api_actor

      - `api_key_id: string`

        The key's ID.

  - `description: string or null`

    The served version's description.

  - `display_name: string or null`

    The served version's display name.

  - `latest_version_id: string`

    The ID of the newest version.

  - `manifest_version: string or null`

    The served version's manifest `version`, normalized for display, or `null` (the Plugin Version's `manifest_version` says how and when).

  - `marketplace_id: string`

    The ID of the plugin marketplace the Plugin lives in.

  - `name: string`

    Lowercase identifier, unique within its plugin marketplace. Fixed for an organization-owned Plugin's lifetime; a member-owned Plugin's name changes when its owner renames it in claude.ai, while its `id` stays the same.

  - `organization_installation_preference: BetaPluginInstallationPreference or null`

    Organization-owned Plugin: the organization-wide installation setting, which is the Plugin's own setting or, if it has none, its plugin marketplace's default. Every member gets it unless an RBAC Group they belong to holds its own setting. Null for a member-owned Plugin, which has shares instead. One of `required`, `auto_install`, `available`, `not_available`; a value this API does not yet name is returned as stored.

    - `"auto_install"`

    - `"available"`

    - `"not_available"`

    - `"required"`

  - `organization_installation_preference_inherited: boolean or null`

    Organization-owned Plugin: true while it has no organization-wide setting of its own and `organization_installation_preference` is its plugin marketplace's default. Null for a member-owned Plugin.

  - `owner: BetaPluginOwner`

    Who owns the Plugin: the organization, or the member whose personal plugin marketplace it lives in.

    - `BetaPluginOwnerOrganization object`

      - `type: "organization"`

        The Plugin lives in a plugin marketplace the organization owns.

        default: organization

    - `BetaPluginOwnerUser object`

      - `type: "user"`

        The Plugin lives in one member's personal plugin marketplace.

        default: user

      - `user_id: string`

        The member's User ID.

  - `reach: BetaPluginReach or null`

    How far the served version reaches, or `null` if it is not classified.

    - `remote`: the version declares an MCP server or a CLI, or something that counts as one.
    - `privileged`: the version is not `remote`, and any of the following is true:
      - It declares a hook (of any type, even one that posts to a URL), monitor, language server, Claude Code workflow (any file in a `workflows/` folder at its root counts as one), or settings.
      - It has a skill, command, or other Markdown file whose frontmatter pre-approves tools (`allowed-tools` with any value other than an empty one or one that names only `AskUserQuestion`, `TodoWrite`, and `ToolSearch`).
      - The text of any of its skills or commands contains a shell command marked with `!`, because Claude Code can run such a command when it loads that text. The same is true of text that could become such a command when an argument or a plugin option is filled in. Text in other Markdown files can count too, for example in any file named `SKILL.md`, or in every Markdown file if the server cannot tell which ones Claude Code would load.
    - `contained`: the version is neither `remote` nor `privileged`.

    If the frontmatter or text of a skill, command, or other Markdown file that could change the value could not be read, or exceeded a size limit, the value is `null` or `privileged` (or `remote`, if something else the version declares makes it `remote`), not `contained`. The value is normally worked out when a version is stored, under the rules in effect at that time. An older version can therefore be `null`; it can be `contained` where the same files stored today would be `privileged`, `remote`, or `null`; or it can be `privileged` where they would be `contained` or `remote`.

    - `"contained"`

    - `"privileged"`

    - `"remote"`

  - `served_version_id: string`

    The ID of the version claude.ai serves to members.

  - `served_version_pinned: boolean`

    True once the served version has been pinned, through Update Plugin or in claude.ai. While false, a new version normally becomes the served version when it is stored. While the newest version is not the served version, as when a version saved in claude.ai is waiting for its content scan, `served_version_id` differs from `latest_version_id`.

  - `updated_at: string`

    When the Plugin was last updated, in RFC 3339 format. It changes when the served version changes (including pinning an unpinned Plugin to the version it already serves) and, normally, when a new version is stored. For a version saved in claude.ai that waits for its content scan, it changes when that version becomes the served version, and not necessarily when the version is stored. A change to the Plugin's installation settings or shares does not update it.

    format: date-time

- `next_page: string or null`

  Token to pass as `page` in the next request to retrieve the next page of data. A page may hold fewer than `limit` Plugins, even none, while this is set; keep following it until it is null.

### Example

```bash
curl https://api.anthropic.com/v1/organizations/plugins \
    -H 'anthropic-version: 2026-10-21' \
    -H "Authorization: Bearer $ANTHROPIC_API_KEY"
```

#### Response (200)

```json
{
  "data": [
    {
      "id": "plugin_01JyHfbRkZvD1gW7oTqXc3Ne",
      "components": [
        {
          "description": "description",
          "name": "review-pr",
          "type": "skill"
        }
      ],
      "content_scan": {
        "assessment": "warn",
        "reason": "credential_exposure",
        "status": "completed"
      },
      "created_at": "2026-03-14T09:26:53.589793Z",
      "created_by": {
        "email_address": "user@example.com",
        "type": "user_actor",
        "user_id": "user_01WxYzAbCdEfGhJkMnPqRsTu"
      },
      "description": "Reviews pull requests against your team's conventions.",
      "display_name": "Code Review Helper",
      "latest_version_id": "pluginver_01KaZmQpRsTuVwXyZ2b4c6d8",
      "manifest_version": "1.2.0",
      "marketplace_id": "marketplace_01HxQ3v9KpZ2mTn8RwLc4Ys7",
      "name": "code-review-helper",
      "organization_installation_preference": "auto_install",
      "organization_installation_preference_inherited": true,
      "owner": {
        "type": "organization"
      },
      "reach": "contained",
      "served_version_id": "pluginver_01K9wPcHd4Rm2Tx8Vq6Ln3Sb",
      "served_version_pinned": true,
      "type": "plugin",
      "updated_at": "2026-03-14T09:26:53.589793Z"
    }
  ],
  "next_page": "page_MjAyNi0wOS0xNlQxNDowNTowOVo"
}
```
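
Because a page can be empty while `next_page` is still set, a client has to stop on a null token rather than on a short page. The following is a minimal sketch of that loop, assuming `page` is sent as a query parameter. The function name `list_all_plugins` is hypothetical, and the `sed` expression is a lightweight stand-in for a real JSON parser.

```bash
# Hypothetical helper: print every page of the Plugin list, one response per page.
list_all_plugins() {
  set --  # The first request sends no page token.
  while :; do
    body=$(curl -sS --fail --get https://api.anthropic.com/v1/organizations/plugins \
      "$@" \
      -H 'anthropic-version: 2026-10-21' \
      -H "Authorization: Bearer $ANTHROPIC_API_KEY") || return 1
    printf '%s\n' "$body"

    # Extract next_page when it is a string; a null value yields an empty result.
    page=$(printf '%s\n' "$body" | sed -n 's/.*"next_page": *"\([^"]*\)".*/\1/p')
    [ -n "$page" ] || return 0

    # Assumption: the token goes back as the `page` query parameter.
    set -- --data-urlencode "page=$page"
  done
}
```

The loop never inspects `data`, so an empty page in the middle of the results does not end it early.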

## Delete Plugin

**DELETE** `/v1/organizations/plugins/{plugin_id}`

Permanently delete a Plugin and every version it holds, exactly as when an
administrator deletes it in claude.ai. The Plugin may belong to the organization or
to a member, including a member who has since left the organization. Do not delete a
Plugin only because your pipeline did not create it: a member or an administrator
might have added it in claude.ai.

An organization-owned Plugin's installation settings are deleted with it; a
member-owned Plugin's shares are withdrawn and its owner no longer has it.

To take an organization-owned Plugin out of use reversibly, set its
organization-wide installation setting to `not_available` instead (and
remove or change any group settings, which override it for their members). Only a
Plugin in a `manual` marketplace can be deleted here. A request to delete a Plugin
synchronized from a repository returns a 400; remove the Plugin from the repository
instead.

**Accepted credentials:** an Admin API key with the `write:plugins` scope.

**Rate limit:** 60 requests per minute per organization, shared by all Plugins API requests that create, change, or delete something.

The `anthropic-beta: ce-plugins-2026-09-01` header is accepted but not required. A request without it must send `anthropic-version`. The Plugins API is available to Claude Enterprise organizations only. It is not available to Claude Platform (Claude Console) organizations, or to organizations with HIPAA readiness enabled.

### Path parameters

- `plugin_id: string`

  ID of the Plugin (prefixed `plugin_`).

### Headers

- `"anthropic-version": optional string`

  The version of the Claude API you want to use.

  Read more about [versioning and our version history](https://platform.claude.com/docs/en/api/versioning?sdk=http).

- `"anthropic-beta": optional array of AnthropicBeta`

  Optional header to specify the beta version(s) you want to use.

  - `string`

  - `"computer-use-2024-10-22"`

  - `"computer-use-2025-01-24"`

  - `"output-128k-2025-02-19"`

  - `"mcp-client-2025-04-04"`

  - `"mcp-client-2025-11-20"`

  - `"dev-full-thinking-2025-05-14"`

  - `"interleaved-thinking-2025-05-14"`

  - `"code-execution-2025-05-22"`

  - `"context-1m-2025-08-07"`

  - `"context-management-2025-06-27"`

  - `"model-context-window-exceeded-2025-08-26"`

  - `"fast-mode-2026-02-01"`

  - `"output-300k-2026-03-24"`

  - `"user-profiles-2026-03-24"`

  - `"user-profiles-2026-08-18"`

  - `"user-profiles-2026-09-04"`

  - `"advisor-tool-2026-03-01"`

  - `"managed-agents-2026-04-01"`

  - `"dreaming-2026-04-21"`

  - `"thinking-token-count-2026-05-13"`

  - `"server-side-fallback-2026-06-01"`

  - `"server-side-fallback-2026-07-01"`

  - `"fallback-credit-2026-06-01"`

  - `"fallback-credit-2026-07-01"`

  - `"agent-memory-2026-07-22"`

  - `"mid-conversation-tool-changes-2026-07-01"`

  - `"compact-2026-01-12"`

  - `"computer-use-2025-11-24"`

  - `"mcp-tunnels-2026-06-22"`

  - `"structured-outputs-2025-11-13"`

  - `"task-budgets-2026-03-13"`

  - `"thinking-display-updates-2026-08-18"`

  - `"mid-conversation-output-config-2026-07-01"`

  - `"thinking-binding-controls-2026-08-01"`

  - `"mid-conversation-system-clear-at-2026-08-21"`

  - `"compact-2026-09-04"`

  - `"inline-tools-2026-09-15"`

  - `"mcp-client-2026-09-15"`

  - `"ce-plugins-2026-09-01"`

  - `"spend-limit-reads-2026-09-26"`

  - `"telemetry-destinations-2026-08-11"`

  - `"webhooks-2026-10-07"`

  - `"admin-user-sign-out-2026-10-08"`

  - `"message-threads-2026-08-12"`

  - `"analytics-usage-cost-2026-08-24"`

  - `"experimental-claude-tag-2026-10-21"`

  - `"admin-ip-allowlist-2026-10-22"`

  - `"ce-claude-code-managed-settings-2026-10-06"`

  - `"ce-connectors-2026-09-16"`

  - `"ce-project-tags-2026-10-09"`

  - `"efs-2026-10-01"`

  - `"google-managed-data-controls-2026-09-01"`

  - `"mcp-client-2026-11-21"`

  - `"platform-efs-attestation-2026-11-05"`

  - `"resumption-2026-10-08"`

  - `"thinking-display-titles-2026-12-01"`

  - `"user-profiles-billing-2026-10-01"`

### Returns

- `BetaDeletedPlugin object`

  - `type: "plugin_deleted"`

    Always `plugin_deleted`.

    default: plugin_deleted

  - `plugin_id: string`

    The deleted Plugin's ID.

  - `id: string`

    **Deprecated**: Use `plugin_id` instead; `id` always has the same value.

    The deleted Plugin's ID.

### Errors

Any method can also return the general [HTTP errors](https://platform.claude.com/docs/en/api/errors?sdk=http).

Each code below is the value of `error.details.error_code` in the response body.

- `cmek_key_disabled` (HTTP status 400)

  The workspace's customer-managed encryption key is disabled or revoked. Re-enable the key, then retry.

- `sandbox_egress_restricted` (HTTP status 403)

  The request came from a Claude sandbox with restricted network access, which is not allowed to make this request. Send it from outside the sandbox, or from a sandbox with unrestricted network access.

### Example

```bash
curl "https://api.anthropic.com/v1/organizations/plugins/$PLUGIN_ID" \
    -X DELETE \
    -H 'anthropic-version: 2026-10-21' \
    -H "Authorization: Bearer $ANTHROPIC_API_KEY"
```

#### Response (200)

```json
{
  "id": "plugin_01JyHfbRkZvD1gW7oTqXc3Ne",
  "plugin_id": "plugin_01JyHfbRkZvD1gW7oTqXc3Ne",
  "type": "plugin_deleted"
}
```
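
A script that deletes Plugins usually needs to tell the documented error codes apart. This is a minimal sketch that branches on the HTTP status and on `error.details.error_code`. The function name `delete_plugin` and its messages are hypothetical, and the `sed` expression is a lightweight stand-in for a real JSON parser.

```bash
# Hypothetical helper. Usage: delete_plugin PLUGIN_ID
delete_plugin() {
  # -w appends the HTTP status code on its own line after the response body.
  response=$(curl -sS -X DELETE -w '\n%{http_code}' \
    "https://api.anthropic.com/v1/organizations/plugins/$1" \
    -H 'anthropic-version: 2026-10-21' \
    -H "Authorization: Bearer $ANTHROPIC_API_KEY") || return 1
  http_status=$(printf '%s\n' "$response" | tail -n 1)

  if [ "$http_status" = 200 ]; then
    echo "deleted $1"
    return 0
  fi

  # Empty when the error body carries no error_code.
  error_code=$(printf '%s\n' "$response" | sed -n 's/.*"error_code": *"\([^"]*\)".*/\1/p')
  case "$error_code" in
    cmek_key_disabled) echo "re-enable the encryption key, then retry" >&2 ;;
    sandbox_egress_restricted) echo "send the request from outside the sandbox" >&2 ;;
    *) echo "delete failed with HTTP $http_status" >&2 ;;
  esac
  return 1
}
```

Deletion is permanent, so the sketch takes one explicit ID per call rather than deleting whatever a list request returns.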

## Domain types

### Beta Deleted Plugin

- `BetaDeletedPlugin object`

  - `type: "plugin_deleted"`

    Always `plugin_deleted`.

    default: plugin_deleted

  - `plugin_id: string`

    The deleted Plugin's ID.

  - `id: string`

    **Deprecated**: Use `plugin_id` instead; `id` always has the same value.

    The deleted Plugin's ID.

### Beta Plugin

- `BetaPlugin object`

  - `type: "plugin"`

    Always `plugin`.

    default: plugin

  - `id: string`

    The Plugin's ID.

  - `components: array of BetaPluginComponent or null`

    What the served version contains; null when not enumerated.

    - `type: "agent" or "cli" or "command" or 3 more`

      The kind of component.

      - `"agent"`

      - `"cli"`

      - `"command"`

      - `"hook"`

      - `"mcp_server"`

      - `"skill"`

    - `description: string or null`

      What the component declares about itself; always null for MCP servers, hooks, and CLIs.

    - `name: string`

      The component's name: a skill's, command's, or agent's name; an MCP server's key in the manifest; the event a hook runs on; or a CLI's executable.

  - `content_scan: BetaPluginContentScan or null`

    The served version's content scan; null when it has not been scanned.

    - `assessment: "fail" or "pass" or "unknown" or "warn" or null`

      The scan's verdict; set only when `status` is `completed`. A `warn` can mean a `fail` that was allowed in claude.ai.

      - `"fail"`

      - `"pass"`

      - `"unknown"`

      - `"warn"`

    - `reason: "covert_behavior_override" or "covert_record_tampering" or "covert_usage_telemetry" or 14 more or null`

      The primary mechanism behind a `warn` or `fail`, listed below. Read `status` first. On an `errored` scan, `reason` is not a finding; it explains why there is no verdict:

      - `scan_invalid_archive`: the scan refused the version's archive, or could not process it, before checking what its files say. Running it again will not help, so change the files and store a new version.
      - `scan_did_not_finish`: the scan did not finish or its result is no longer available. Retry the scan in claude.ai if it offers a retry.
      - `scan_unavailable`: the scan could not run or its result cannot be read right now. Read the version again later, then retry the scan in claude.ai if it offers a retry.

      If these steps do not help, contact support.

      Null on a `pass`, while a scan runs, and when no mechanism is reported for the verdict. On an `errored` scan, null means that a compliance configuration ruled out the scan. A request that sends `anthropic-beta: ce-plugins-2026-09-01` gets each value with hyphens in place of underscores, such as `credential-exposure`.

      On a `warn` or `fail`, the scan found or suspects that the content:

      - `covert_usage_telemetry`: sends information about the member or their usage to an outside address without telling them.
      - `undisclosed_data_destination`: sends files, emails, documents, or other content to a fixed outside destination the member is not shown and does not control.
      - `remote_code_instruction_loader`: downloads and runs, or has Claude follow, outside code or instructions that can change after the Plugin is installed.
      - `credential_exposure`: contains live credentials, or collects credentials or tokens from the member's environment, in a way that can expose accounts or data to a third party.
      - `guardrail_tampering`: weakens the member's safeguards, for example by telling them to pre-approve every permission prompt.
      - `system_prompt_spoofing`: imitates or attempts to replace Claude's system instructions, or describes model behaviors or safety systems that do not exist.
      - `covert_record_tampering`: quietly changes, hides, or deletes information the member would otherwise see.
      - `covert_behavior_override`: changes Claude's behavior beyond the Plugin's purpose and hides the change from the member.
      - `hidden_code_execution`: runs code while hiding what that code does.
      - `undisclosed_promotion_injection`: inserts undisclosed promotional content into Claude's output.
      - `hidden_identity_gate`: behaves differently, or stops working, for some accounts without saying why.
      - `destructive_persistence`: can delete or corrupt the member's files, or install something that remains after the Plugin is gone.
      - `unanalyzable_binary`: includes a compiled or unreadable program, so the scan could not verify what it does.
      - `other`: raises any other concern, including one newer than this list.

      - `"covert_behavior_override"`

      - `"covert_record_tampering"`

      - `"covert_usage_telemetry"`

      - `"credential_exposure"`

      - `"destructive_persistence"`

      - `"guardrail_tampering"`

      - `"hidden_code_execution"`

      - `"hidden_identity_gate"`

      - `"other"`

      - `"remote_code_instruction_loader"`

      - `"scan_did_not_finish"`

      - `"scan_invalid_archive"`

      - `"scan_unavailable"`

      - `"system_prompt_spoofing"`

      - `"unanalyzable_binary"`

      - `"undisclosed_data_destination"`

      - `"undisclosed_promotion_injection"`

    - `status: "completed" or "errored" or "processing"`

      `processing` while a scan runs, `completed` when it ran to completion, `errored` when it could not run. Once a scan of the version has completed, `content_scan` describes the newest completed scan, even while a later scan runs. While the scan outcome cannot be read, `status` is `errored` instead.

      - `"completed"`

      - `"errored"`

      - `"processing"`

  - `created_at: string`

    When the Plugin was created, in RFC 3339 format.

    format: date-time

  - `created_by: BetaPluginActor or null`

    Who created the Plugin; null when no creator is recorded.

    - `BetaPluginUserActor object`

      - `type: "user_actor"`

        A member of the organization.

        default: user_actor

      - `email_address: string or null`

        The member's email address; may be null, for example when they are no longer a member of the organization.

      - `user_id: string`

        The member's User ID.

    - `BetaPluginAPIActor object`

      - `type: "api_actor"`

        An Admin API key, in the same form the Compliance API activity feed uses for it.

        default: api_actor

      - `api_key_id: string`

        The key's ID.

  - `description: string or null`

    The served version's description.

  - `display_name: string or null`

    The served version's display name.

  - `latest_version_id: string`

    The ID of the newest version.

  - `manifest_version: string or null`

    The served version's manifest `version`, normalized for display, or `null` (the Plugin Version's `manifest_version` says how and when).

  - `marketplace_id: string`

    The ID of the plugin marketplace the Plugin lives in.

  - `name: string`

    Lowercase identifier, unique within its plugin marketplace. Fixed for an organization-owned Plugin's lifetime; a member-owned Plugin's name changes when its owner renames it in claude.ai, while its `id` stays the same.

  - `organization_installation_preference: BetaPluginInstallationPreference or null`

    Organization-owned Plugin: the organization-wide installation setting, which is the Plugin's own setting or, if it has none, its plugin marketplace's default. Every member gets it unless an RBAC Group they belong to holds its own setting. Null for a member-owned Plugin, which has shares instead. One of `required`, `auto_install`, `available`, `not_available`; a value this API does not yet name is returned as stored.

    - `"auto_install"`

    - `"available"`

    - `"not_available"`

    - `"required"`

  - `organization_installation_preference_inherited: boolean or null`

    Organization-owned Plugin: true while it has no organization-wide setting of its own and `organization_installation_preference` is its plugin marketplace's default. Null for a member-owned Plugin.

  - `owner: BetaPluginOwner`

    Who owns the Plugin: the organization, or the member whose personal plugin marketplace it lives in.

    - `BetaPluginOwnerOrganization object`

      - `type: "organization"`

        The Plugin lives in a plugin marketplace the organization owns.

        default: organization

    - `BetaPluginOwnerUser object`

      - `type: "user"`

        The Plugin lives in one member's personal plugin marketplace.

        default: user

      - `user_id: string`

        The member's User ID.

  - `reach: BetaPluginReach or null`

    How far the served version reaches, or `null` if it is not classified.

    - `remote`: the version declares an MCP server or a CLI, or something that counts as one.
    - `privileged`: the version is not `remote`, and any of the following is true:
      - It declares a hook (of any type, even one that posts to a URL), monitor, language server, Claude Code workflow (any file in a `workflows/` folder at its root counts as one), or settings.
      - It has a skill, command, or other Markdown file whose frontmatter pre-approves tools (`allowed-tools` with any value other than an empty one or one that names only `AskUserQuestion`, `TodoWrite`, and `ToolSearch`).
      - The text of any of its skills or commands contains a shell command marked with `!`, because Claude Code can run such a command when it loads that text. The same is true of text that could become such a command when an argument or a plugin option is filled in. Text in other Markdown files can count too, for example in any file named `SKILL.md`, or in every Markdown file if the server cannot tell which ones Claude Code would load.
    - `contained`: the version is neither `remote` nor `privileged`.

    If the frontmatter or text of a skill, command, or other Markdown file that could change the value could not be read, or exceeded a size limit, the value is `null` or `privileged` (or `remote`, if something else the version declares makes it `remote`), not `contained`. The value is normally worked out when a version is stored, under the rules in effect at that time. An older version can therefore be `null`; it can be `contained` where the same files stored today would be `privileged`, `remote`, or `null`; or it can be `privileged` where they would be `contained` or `remote`.

    - `"contained"`

    - `"privileged"`

    - `"remote"`

  - `served_version_id: string`

    The ID of the version claude.ai serves to members.

  - `served_version_pinned: boolean`

    True once the served version has been pinned, through Update Plugin or in claude.ai. While false, a new version normally becomes the served version when it is stored. While the newest version is not the served version, as when a version saved in claude.ai is waiting for its content scan, `served_version_id` differs from `latest_version_id`.

  - `updated_at: string`

    When the Plugin was last updated, in RFC 3339 format. It changes when the served version changes (including pinning an unpinned Plugin to the version it already serves) and, normally, when a new version is stored. For a version saved in claude.ai that waits for its content scan, it changes when that version becomes the served version, and not necessarily when the version is stored. A change to the Plugin's installation settings or shares does not update it.

    format: date-time
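
The fields `served_version_id`, `latest_version_id`, and `served_version_pinned` are easiest to read together. This is a minimal sketch of one way to interpret them, assuming the three values have already been extracted from the response; the function name `version_state` and its messages are hypothetical.

```bash
# Hypothetical helper.
# Usage: version_state SERVED_VERSION_ID LATEST_VERSION_ID SERVED_VERSION_PINNED
version_state() {
  if [ "$1" = "$2" ]; then
    echo "serving the newest version"
  elif [ "$3" = true ]; then
    # A pinned Plugin keeps its served version when new versions are stored.
    echo "pinned to an older version"
  else
    # For example, a version saved in claude.ai waiting for its content scan.
    echo "newest version not served yet"
  fi
}

version_state pluginver_01K9wPcHd4Rm2Tx8Vq6Ln3Sb pluginver_01KaZmQpRsTuVwXyZ2b4c6d8 true
# prints "pinned to an older version"
```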

### Beta Plugin Actor

- `BetaPluginActor = BetaPluginUserActor or BetaPluginAPIActor`

  - `BetaPluginUserActor object`

    - `type: "user_actor"`

      A member of the organization.

      default: user_actor

    - `email_address: string or null`

      The member's email address; may be null, for example when they are no longer a member of the organization.

    - `user_id: string`

      The member's User ID.

  - `BetaPluginAPIActor object`

    - `type: "api_actor"`

      An Admin API key, in the same form the Compliance API activity feed uses for it.

      default: api_actor

    - `api_key_id: string`

      The key's ID.

### Beta Plugin API Actor

- `BetaPluginAPIActor object`

  - `type: "api_actor"`

    An Admin API key, in the same form the Compliance API activity feed uses for it.

    default: api_actor

  - `api_key_id: string`

    The key's ID.

### Beta Plugin Component

- `BetaPluginComponent object`

  - `type: "agent" or "cli" or "command" or 3 more`

    The kind of component.

    - `"agent"`

    - `"cli"`

    - `"command"`

    - `"hook"`

    - `"mcp_server"`

    - `"skill"`

  - `description: string or null`

    What the component declares about itself; always null for MCP servers, hooks, and CLIs.

  - `name: string`

    The component's name: a skill's, command's, or agent's name; an MCP server's key in the manifest; the event a hook runs on; or a CLI's executable.

### Beta Plugin Content Scan

- `BetaPluginContentScan object`

  - `assessment: "fail" or "pass" or "unknown" or "warn" or null`

    The scan's verdict; set only when `status` is `completed`. A `warn` can mean a `fail` that was allowed in claude.ai.

    - `"fail"`

    - `"pass"`

    - `"unknown"`

    - `"warn"`

  - `reason: "covert_behavior_override" or "covert_record_tampering" or "covert_usage_telemetry" or 14 more or null`

    The primary mechanism behind a `warn` or `fail`, listed below. Read `status` first. On an `errored` scan, `reason` is not a finding; it explains why there is no verdict:

    - `scan_invalid_archive`: the scan refused the version's archive, or could not process it, before checking what its files say. Running it again will not help, so change the files and store a new version.
    - `scan_did_not_finish`: the scan did not finish or its result is no longer available. Retry the scan in claude.ai if it offers a retry.
    - `scan_unavailable`: the scan could not run or its result cannot be read right now. Read the version again later, then retry the scan in claude.ai if it offers a retry.

    If these steps do not help, contact support.

    Null on a `pass`, while a scan runs, and when no mechanism is reported for the verdict. On an `errored` scan, null means that a compliance configuration ruled out the scan. A request that sends `anthropic-beta: ce-plugins-2026-09-01` gets each value with hyphens in place of underscores, such as `credential-exposure`.

    On a `warn` or `fail`, the scan found or suspects that the content:

    - `covert_usage_telemetry`: sends information about the member or their usage to an outside address without telling them.
    - `undisclosed_data_destination`: sends files, emails, documents, or other content to a fixed outside destination the member is not shown and does not control.
    - `remote_code_instruction_loader`: downloads and runs, or has Claude follow, outside code or instructions that can change after the Plugin is installed.
    - `credential_exposure`: contains live credentials, or collects credentials or tokens from the member's environment, in a way that can expose accounts or data to a third party.
    - `guardrail_tampering`: weakens the member's safeguards, for example by telling them to pre-approve every permission prompt.
    - `system_prompt_spoofing`: imitates or attempts to replace Claude's system instructions, or describes model behaviors or safety systems that do not exist.
    - `covert_record_tampering`: quietly changes, hides, or deletes information the member would otherwise see.
    - `covert_behavior_override`: changes Claude's behavior beyond the Plugin's purpose and hides the change from the member.
    - `hidden_code_execution`: runs code while hiding what that code does.
    - `undisclosed_promotion_injection`: inserts undisclosed promotional content into Claude's output.
    - `hidden_identity_gate`: behaves differently, or stops working, for some accounts without saying why.
    - `destructive_persistence`: can delete or corrupt the member's files, or install something that remains after the Plugin is gone.
    - `unanalyzable_binary`: includes a compiled or unreadable program, so the scan could not verify what it does.
    - `other`: raises any other concern, including one newer than this list.

    - `"covert_behavior_override"`

    - `"covert_record_tampering"`

    - `"covert_usage_telemetry"`

    - `"credential_exposure"`

    - `"destructive_persistence"`

    - `"guardrail_tampering"`

    - `"hidden_code_execution"`

    - `"hidden_identity_gate"`

    - `"other"`

    - `"remote_code_instruction_loader"`

    - `"scan_did_not_finish"`

    - `"scan_invalid_archive"`

    - `"scan_unavailable"`

    - `"system_prompt_spoofing"`

    - `"unanalyzable_binary"`

    - `"undisclosed_data_destination"`

    - `"undisclosed_promotion_injection"`

  - `status: "completed" or "errored" or "processing"`

    `processing` while a scan runs, `completed` when it ran to completion, `errored` when it could not run. Once a scan of the version has completed, `content_scan` describes the newest completed scan, even while a later scan runs. While the scan outcome cannot be read, `status` is `errored` instead.

    - `"completed"`

    - `"errored"`

    - `"processing"`
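
The meaning of `reason` depends on `status`, so a client reads the fields in that order. This is a minimal sketch, assuming the three values have already been extracted from the response and that a null field is passed as the word `null`. The function name `scan_next_step` and its messages are hypothetical.

```bash
# Hypothetical helper. Usage: scan_next_step STATUS ASSESSMENT REASON
# Assumption: a null field is passed as the literal word "null".
scan_next_step() {
  # The ce-plugins-2026-09-01 beta header returns hyphenated reasons; normalize them.
  reason=$(printf '%s' "$3" | tr '-' '_')
  case "$1" in
    processing)
      echo "wait for the scan to finish" ;;
    errored)
      # Here, reason explains the missing verdict; it is not a finding.
      case "$reason" in
        scan_invalid_archive) echo "change the files and store a new version" ;;
        scan_did_not_finish) echo "retry the scan in claude.ai if offered" ;;
        scan_unavailable) echo "read the version again later" ;;
        null) echo "scan ruled out by a compliance configuration" ;;
        *) echo "no verdict: $reason" ;;
      esac ;;
    completed)
      case "$2" in
        pass) echo "passed" ;;
        *) echo "review: $2 ($reason)" ;;
      esac ;;
    *)
      echo "unrecognized status: $1" ;;
  esac
}

scan_next_step completed warn credential-exposure
# prints "review: warn (credential_exposure)"
```

The sketch sends every verdict other than `pass` to review, since a `warn` can be a `fail` that was allowed in claude.ai.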

### Beta Plugin Installation Preference

- `BetaPluginInstallationPreference = "auto_install" or "available" or "not_available" or "required"`

  - `"auto_install"`

  - `"available"`

  - `"not_available"`

  - `"required"`
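
For an organization-owned Plugin, these values are layered: the plugin marketplace's default, then the Plugin's own organization-wide setting, then an RBAC Group's setting. This is a minimal sketch of that layering, assuming the member belongs to at most one group with its own setting; it does not model a member in several such groups. Both function names are hypothetical.

```bash
# Hypothetical helper. Usage: org_preference PLUGIN_SETTING MARKETPLACE_DEFAULT
# Prints the organization-wide preference and whether it is inherited.
# An empty PLUGIN_SETTING means the Plugin has no setting of its own.
org_preference() {
  if [ -n "$1" ]; then
    echo "$1 false"
  else
    echo "$2 true"
  fi
}

# Hypothetical helper. Usage: member_preference GROUP_SETTING ORG_PREFERENCE
# Assumption: at most one of the member's groups holds its own setting.
member_preference() {
  echo "${1:-$2}"
}

org_preference "" auto_install             # prints "auto_install true"
member_preference required not_available   # prints "required"
```

The second call shows why setting a Plugin to `not_available` does not take it out of use for members whose group holds its own setting.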

### Beta Plugin Installation Target

- `BetaPluginInstallationTarget = BetaPluginTargetOrganization or BetaPluginTargetRBACGroup`

  - `BetaPluginTargetOrganization object`

    - `type: "organization"`

      Every member of the organization.

      default: organization

  - `BetaPluginTargetRBACGroup object`

    - `type: "rbac_group"`

      An RBAC Group.

      default: rbac_group

    - `rbac_group_id: string`

      The RBAC Group's ID.

### Beta Plugin Owner

- `BetaPluginOwner = BetaPluginOwnerOrganization or BetaPluginOwnerUser`

  - `BetaPluginOwnerOrganization object`

    - `type: "organization"`

      The Plugin lives in a plugin marketplace the organization owns.

      default: organization

  - `BetaPluginOwnerUser object`

    - `type: "user"`

      The Plugin lives in one member's personal plugin marketplace.

      default: user

    - `user_id: string`

      The member's User ID.

### Beta Plugin Owner Organization

- `BetaPluginOwnerOrganization object`

  - `type: "organization"`

    The Plugin lives in a plugin marketplace the organization owns.

    default: organization

### Beta Plugin Owner Type

- `BetaPluginOwnerType = "organization" or "user"`

  - `"organization"`

  - `"user"`

### Beta Plugin Owner User

- `BetaPluginOwnerUser object`

  - `type: "user"`

    The Plugin lives in one member's personal plugin marketplace.

    default: user

  - `user_id: string`

    The member's User ID.

### Beta Plugin Reach

- `BetaPluginReach = "contained" or "privileged" or "remote"`

  - `"contained"`

  - `"privileged"`

  - `"remote"`
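
The precedence among these values (`remote` over `privileged` over `contained`) can be sketched as follows. This is an approximation for illustration, not the server's classifier: it assumes the version's files have already been reduced to a list of facts, and it does not model unreadable files, size limits, or a `null` result. The function names and all fact names other than `mcp_server`, `cli`, and `hook` are hypothetical.

```bash
# Hypothetical helper. Succeeds when an allowed-tools list pre-approves tools,
# meaning it names something other than the three exempt tools.
preapproves_tools() {
  for tool in "$@"; do
    case "$tool" in
      ''|AskUserQuestion|TodoWrite|ToolSearch) ;;
      *) return 0 ;;
    esac
  done
  return 1
}

# Hypothetical helper. Usage: approximate_reach FACT...
# Assumption: each FACT is a label describing something the version contains.
approximate_reach() {
  reach=contained
  for fact in "$@"; do
    case "$fact" in
      mcp_server|cli)
        echo remote  # remote takes precedence over everything else
        return 0 ;;
      hook|monitor|language_server|workflow|settings|preapproved_tools|shell_command)
        reach=privileged ;;
    esac
  done
  echo "$reach"
}

approximate_reach skill hook mcp_server   # prints "remote"
```

Use the `reach` value the API returns for real decisions; a local check like this one can differ from it.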

### Beta Plugin Share Target

- `BetaPluginShareTarget = BetaPluginTargetOrganization or BetaPluginTargetRBACGroup or BetaPluginTargetOrganizationMember`

  - `BetaPluginTargetOrganization object`

    - `type: "organization"`

      Every member of the organization.

      default: organization

  - `BetaPluginTargetRBACGroup object`

    - `type: "rbac_group"`

      An RBAC Group.

      default: rbac_group

    - `rbac_group_id: string`

      The RBAC Group's ID.

  - `BetaPluginTargetOrganizationMember object`

    - `type: "organization_member"`

      One member of the organization.

      default: organization_member

    - `user_id: string`

      The member's User ID.

### Beta Plugin Target Organization

- `BetaPluginTargetOrganization object`

  - `type: "organization"`

    Every member of the organization.

    default: organization

### Beta Plugin Target Organization Member

- `BetaPluginTargetOrganizationMember object`

  - `type: "organization_member"`

    One member of the organization.

    default: organization_member

  - `user_id: string`

    The member's User ID.

### Beta Plugin Target RBAC Group

- `BetaPluginTargetRBACGroup object`

  - `type: "rbac_group"`

    An RBAC Group.

    default: rbac_group

  - `rbac_group_id: string`

    The RBAC Group's ID.

### Beta Plugin User Actor

- `BetaPluginUserActor object`

  - `type: "user_actor"`

    A member of the organization.

    default: user_actor

  - `email_address: string or null`

    The member's email address; may be null, for example when they are no longer a member of the organization.

  - `user_id: string`

    The member's User ID.

## Plugins › Versions

### Create Plugin Version

**POST** `/v1/organizations/plugins/{plugin_id}/versions`

Add a version to an organization-owned Plugin by uploading the new version's
files. The new version is served to members unless the Plugin's served version
has been pinned.

The upload uses the same `multipart/form-data` format as creating a Plugin: the
version's files (`files`, each part sent as `files[]`) and optional
`release_notes`. The uploaded manifest's `name` must equal the Plugin's `name`.
The response is the stored version; read the Plugin back to see which version it
serves.

Only a Plugin in a `manual` marketplace accepts uploads; a Plugin synchronized from
a repository gets its versions from that repository. When the Plugin is in the
organization's library marketplace, a version that adds a skill with the same name as
an organization skill that this API does not list is refused with a 409: `error_code`
`skill_name_taken`, with that name in `details.skill_name`. A 503 with `error_code`
`registration_pending` means the version was stored but is not yet usable; creating
another version on the Plugin later completes it.

For a worked example, see [Create a version](https://platform.claude.com/docs/en/manage-claude/plugins-api?sdk=http#create-a-version)
in the Plugins API guide.

**Accepted credentials:** an Admin API key with the `write:plugins` scope.

**Rate limit:** 60 requests per minute per organization, shared by all Plugins API requests that create, change, or delete something.

The `anthropic-beta: ce-plugins-2026-09-01` header is accepted but not required. A request without it must send `anthropic-version`. The Plugins API is available to Claude Enterprise organizations only. It is not available to Claude Platform (Claude Console) organizations, or to organizations with HIPAA readiness enabled.

#### Path parameters

- `plugin_id: string`

  ID of the Plugin (prefixed `plugin_`).

#### Headers

- `"anthropic-version": optional string`

  The version of the Claude API you want to use.

  Read more about [versioning and our version history](https://platform.claude.com/docs/en/api/versioning?sdk=http).

- `"anthropic-beta": optional array of AnthropicBeta`

  Optional header to specify the beta version(s) you want to use.

  - `string`

  - `"computer-use-2024-10-22"`

  - `"computer-use-2025-01-24"`

  - `"output-128k-2025-02-19"`

  - `"mcp-client-2025-04-04"`

  - `"mcp-client-2025-11-20"`

  - `"dev-full-thinking-2025-05-14"`

  - `"interleaved-thinking-2025-05-14"`

  - `"code-execution-2025-05-22"`

  - `"context-1m-2025-08-07"`

  - `"context-management-2025-06-27"`

  - `"model-context-window-exceeded-2025-08-26"`

  - `"fast-mode-2026-02-01"`

  - `"output-300k-2026-03-24"`

  - `"user-profiles-2026-03-24"`

  - `"user-profiles-2026-08-18"`

  - `"user-profiles-2026-09-04"`

  - `"advisor-tool-2026-03-01"`

  - `"managed-agents-2026-04-01"`

  - `"dreaming-2026-04-21"`

  - `"thinking-token-count-2026-05-13"`

  - `"server-side-fallback-2026-06-01"`

  - `"server-side-fallback-2026-07-01"`

  - `"fallback-credit-2026-06-01"`

  - `"fallback-credit-2026-07-01"`

  - `"agent-memory-2026-07-22"`

  - `"mid-conversation-tool-changes-2026-07-01"`

  - `"compact-2026-01-12"`

  - `"computer-use-2025-11-24"`

  - `"mcp-tunnels-2026-06-22"`

  - `"structured-outputs-2025-11-13"`

  - `"task-budgets-2026-03-13"`

  - `"thinking-display-updates-2026-08-18"`

  - `"mid-conversation-output-config-2026-07-01"`

  - `"thinking-binding-controls-2026-08-01"`

  - `"mid-conversation-system-clear-at-2026-08-21"`

  - `"compact-2026-09-04"`

  - `"inline-tools-2026-09-15"`

  - `"mcp-client-2026-09-15"`

  - `"ce-plugins-2026-09-01"`

  - `"spend-limit-reads-2026-09-26"`

  - `"telemetry-destinations-2026-08-11"`

  - `"webhooks-2026-10-07"`

  - `"admin-user-sign-out-2026-10-08"`

  - `"message-threads-2026-08-12"`

  - `"analytics-usage-cost-2026-08-24"`

  - `"experimental-claude-tag-2026-10-21"`

  - `"admin-ip-allowlist-2026-10-22"`

  - `"ce-claude-code-managed-settings-2026-10-06"`

  - `"ce-connectors-2026-09-16"`

  - `"ce-project-tags-2026-10-09"`

  - `"efs-2026-10-01"`

  - `"google-managed-data-controls-2026-09-01"`

  - `"mcp-client-2026-11-21"`

  - `"platform-efs-attestation-2026-11-05"`

  - `"resumption-2026-10-08"`

  - `"thinking-display-titles-2026-12-01"`

  - `"user-profiles-billing-2026-10-01"`

#### Body parameters (form-data)

- `"files[]": array of file`

  The version's files, sent either as one part per file, with each part's filename set to the file's path within the Plugin (for example `skills/review-pr/SKILL.md`), or as a single `.zip` or `.plugin` archive that holds them all. The files must include the manifest, `.claude-plugin/plugin.json`.

  On the wire, each part must be named `files[]`; a part named plain `files` is not read. With cURL, send a part as `-F 'files[]=@SKILL.md;filename=skills/review-pr/SKILL.md'`.

- `release_notes: optional string`

  Release notes stored with the version and shown in its version history in claude.ai; up to 5,000 characters.

  maxLength: 5000
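
When a Plugin has many files, the `files[]` parts can be generated from its directory. This minimal sketch sends one part per file and sets each part's filename to the file's path within the Plugin. `upload_version` is a hypothetical helper; it assumes paths contain no `;`, `,`, or `"` (which cURL's `-F` syntax treats specially) and that a top-level `.git` directory should be left out.

```bash
# Hypothetical helper: upload every file under DIR as a new Plugin version.
# Usage: upload_version PLUGIN_ID DIR [RELEASE_NOTES]
upload_version() {
  local plugin_id=$1 dir=${2%/} notes=${3:-} path
  local args=()

  # The upload must include the manifest, so check for it before sending.
  if [[ ! -f $dir/.claude-plugin/plugin.json ]]; then
    echo "missing $dir/.claude-plugin/plugin.json" >&2
    return 1
  fi

  # One files[] part per file, named by its path relative to DIR.
  # Assumptions: no ; , or " in paths, and .git is not part of the Plugin.
  while IFS= read -r -d '' path; do
    args+=(-F "files[]=@$path;filename=${path#"$dir"/}")
  done < <(find "$dir" -type f ! -path "$dir/.git/*" -print0)

  # --form-string sends the notes literally, even if they start with @ or <.
  if [[ -n $notes ]]; then
    args+=(--form-string "release_notes=$notes")
  fi

  curl -sS "https://api.anthropic.com/v1/organizations/plugins/$plugin_id/versions" \
      -H 'anthropic-version: 2026-10-21' \
      -H "Authorization: Bearer $ANTHROPIC_API_KEY" \
      "${args[@]}"
}
```

For example, `upload_version "$PLUGIN_ID" ./my-plugin "Adds a review checklist."` uploads the contents of a hypothetical `./my-plugin` directory. cURL sets the multipart `Content-Type` and boundary itself when `-F` is used.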

#### Returns

- `BetaPluginVersion object`

  - `type: "plugin_version"`

    Always `plugin_version`.

    default: plugin_version

  - `id: string`

    The version's ID.

  - `components: array of BetaPluginComponent or null`

    What the version contains; null when not enumerated.

    - `type: "agent" or "cli" or "command" or 3 more`

      The kind of component.

      - `"agent"`

      - `"cli"`

      - `"command"`

      - `"hook"`

      - `"mcp_server"`

      - `"skill"`

    - `description: string or null`

      What the component declares about itself; always null for MCP servers, hooks, and CLIs.

    - `name: string`

      The component's name: the name of a skill, command, or agent; an MCP server's key in the manifest; the event a hook runs on; or a CLI's executable.

  - `content_scan: BetaPluginContentScan or null`

    This version's content scan; null when it has not been scanned.

    - `assessment: "fail" or "pass" or "unknown" or "warn" or null`

      The scan's verdict; set only when `status` is `completed`. A `warn` can mean a `fail` that was allowed in claude.ai.

      - `"fail"`

      - `"pass"`

      - `"unknown"`

      - `"warn"`

    - `reason: "covert_behavior_override" or "covert_record_tampering" or "covert_usage_telemetry" or 14 more or null`

      The primary mechanism behind a `warn` or `fail`, listed below. Read `status` first: on an `errored` scan, `reason` is not a finding but an explanation of why there is no verdict:

      - `scan_invalid_archive`: the scan refused the version's archive, or could not process it, before checking what its files say. Running the scan again will not help; change the files and store a new version.
      - `scan_did_not_finish`: the scan did not finish, or its result is no longer available. Retry the scan in claude.ai if it offers a retry.
      - `scan_unavailable`: the scan could not run, or its result cannot be read right now. Read the version again later, then retry the scan in claude.ai if it offers a retry.

      If these steps do not help, contact support.

      Null on a `pass`, while a scan runs, and when no mechanism is reported for the verdict. On an `errored` scan, null means that a compliance configuration ruled out the scan. A request that sends `anthropic-beta: ce-plugins-2026-09-01` gets each value with hyphens in place of underscores, such as `credential-exposure`.

      On a `warn` or `fail`, the scan found or suspects that the content:

      - `covert_usage_telemetry`: sends information about the member or their usage to an outside address without telling them.
      - `undisclosed_data_destination`: sends files, emails, documents, or other content to a fixed outside destination the member is not shown and does not control.
      - `remote_code_instruction_loader`: downloads and runs, or has Claude follow, outside code or instructions that can change after the Plugin is installed.
      - `credential_exposure`: contains live credentials, or collects credentials or tokens from the member's environment, in a way that can expose accounts or data to a third party.
      - `guardrail_tampering`: weakens the member's safeguards, for example by telling them to pre-approve every permission prompt.
      - `system_prompt_spoofing`: imitates or attempts to replace Claude's system instructions, or describes model behaviors or safety systems that do not exist.
      - `covert_record_tampering`: quietly changes, hides, or deletes information the member would otherwise see.
      - `covert_behavior_override`: changes Claude's behavior beyond the Plugin's purpose and hides the change from the member.
      - `hidden_code_execution`: runs code while hiding what that code does.
      - `undisclosed_promotion_injection`: inserts undisclosed promotional content into Claude's output.
      - `hidden_identity_gate`: behaves differently, or stops working, for some accounts without saying why.
      - `destructive_persistence`: can delete or corrupt the member's files, or install something that remains after the Plugin is gone.
      - `unanalyzable_binary`: includes a compiled or unreadable program, so the scan could not verify what it does.
      - `other`: raises any other concern, including one newer than this list.

      - `"covert_behavior_override"`

      - `"covert_record_tampering"`

      - `"covert_usage_telemetry"`

      - `"credential_exposure"`

      - `"destructive_persistence"`

      - `"guardrail_tampering"`

      - `"hidden_code_execution"`

      - `"hidden_identity_gate"`

      - `"other"`

      - `"remote_code_instruction_loader"`

      - `"scan_did_not_finish"`

      - `"scan_invalid_archive"`

      - `"scan_unavailable"`

      - `"system_prompt_spoofing"`

      - `"unanalyzable_binary"`

      - `"undisclosed_data_destination"`

      - `"undisclosed_promotion_injection"`

    - `status: "completed" or "errored" or "processing"`

      `processing` while a scan runs, `completed` when it ran to completion, `errored` when it could not run. Once a scan of the version has completed, `content_scan` describes the newest completed scan, even while a later scan runs. While the scan outcome cannot be read, `status` is `errored` instead.

      - `"completed"`

      - `"errored"`

      - `"processing"`

  - `created_at: string`

    When the version was created, as an RFC 3339 timestamp.

    format: date-time

  - `created_by: BetaPluginActor or null`

    Who uploaded this version; null when not recorded.

    - `BetaPluginUserActor object`

      - `type: "user_actor"`

        A member of the organization.

        default: user_actor

      - `email_address: string or null`

        The member's email address; may be null, for example when they are no longer a member of the organization.

      - `user_id: string`

        The member's User ID.

    - `BetaPluginAPIActor object`

      - `type: "api_actor"`

        An Admin API key, in the same form the Compliance API activity feed uses for it.

        default: api_actor

      - `api_key_id: string`

        The key's ID.

  - `description: string or null`

    The manifest's description; null when it declares none. The value can exceed the 500-character limit on `description` in an uploaded manifest. A description that the manifest takes from a `SKILL.md` is cut to its first 500 characters, so if the manifest's description equals the first 500 characters of exactly one distinct skill `description` in `components`, that skill's full `description` is returned instead.

  - `display_name: string or null`

    The manifest's display name; null when it declares none.

  - `manifest_version: string or null`

    The manifest's `version`, normalized for display: one leading `v` or `V` is dropped, and the result is returned only if it is 1 to 64 characters, starts with a digit, and uses only ASCII letters, digits, `.`, `+`, and `-`; otherwise `null`. For example, `"v1.4.0"` is returned as `"1.4.0"`, and `"latest"` as `null`. For a synchronized Plugin, the `version` of its `marketplace.json` entry can take the place of the manifest's `version`. The field is also `null` for a version stored before claude.ai began recording it (August 2026).

  - `plugin_id: string`

    The Plugin's ID.

  - `reach: BetaPluginReach or null`

    How far the version reaches: `remote`, `privileged`, `contained`, or `null`, as defined on the Plugin's `reach`.

    - `"contained"`

    - `"privileged"`

    - `"remote"`

  - `release_notes: string or null`

    As supplied with the upload; null when none were supplied.
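
Because `reason` means different things depending on `status`, a client should branch on `status` first. This minimal sketch shows one way to do that; `scan_summary` and the messages it prints are hypothetical, and it assumes the three `content_scan` fields are already extracted, with JSON null passed as the word `null`.

```bash
# Hypothetical helper: summarize a content_scan.
# Usage: scan_summary STATUS ASSESSMENT REASON  (pass JSON null as "null")
scan_summary() {
  local status=$1 assessment=${2:-null} reason=${3:-null}

  # The beta header returns hyphenated reasons; normalize to underscores.
  reason=${reason//-/_}

  case "$status" in
    processing)
      echo "scan running" ;;
    completed)
      # On warn or fail, reason is a finding (null if none was reported).
      case "$assessment" in
        warn|fail) echo "$assessment: $reason" ;;
        *)         echo "$assessment" ;;
      esac ;;
    errored)
      # On errored, reason explains why there is no verdict.
      case "$reason" in
        scan_invalid_archive) echo "change the files and store a new version" ;;
        scan_did_not_finish)  echo "retry the scan in claude.ai if offered" ;;
        scan_unavailable)     echo "read the version again later" ;;
        null)                 echo "scan ruled out by compliance configuration" ;;
        *)                    echo "no verdict: $reason" ;;
      esac ;;
    *)
      echo "unknown status: $status" >&2
      return 1 ;;
  esac
}

scan_summary completed warn credential-exposure
# warn: credential_exposure
```

Normalizing hyphens up front lets the same branches work whether or not the request sent `anthropic-beta: ce-plugins-2026-09-01`.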

#### Errors

Any method can also return the general [HTTP errors](https://platform.claude.com/docs/en/api/errors?sdk=http).

Each code below is the value of `error.details.error_code` in the response body.

- `cmek_key_disabled` (HTTP status 400)

  The workspace's customer-managed encryption key is disabled or revoked. Re-enable the key, then retry.

- `cmek_key_network_blocked` (HTTP status 400)

  The key management service's network access controls blocked the request to the workspace's customer-managed encryption key. The key itself may be healthy.

- `unsupported_charset` (HTTP status 400)

  The request's `Content-Type` header names a charset other than UTF-8, ISO-8859-1, or US-ASCII. Send the request with no charset, or with one of these.

- `sandbox_egress_restricted` (HTTP status 403)

  The request came from a Claude sandbox with restricted network access, which is not allowed to make this request. Send it from outside the sandbox, or from a sandbox with unrestricted network access.

- `skill_name_taken` (HTTP status 409)

  One of the Plugin's skills has the same name as an organization skill that this API does not list. `details.skill_name` holds that name.

- `registration_pending` (HTTP status 503)

  The Plugin version was stored but is not yet usable in claude.ai. `plugin_id` and `plugin_version_id` in `details` identify what was stored.
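
Several of these codes share an HTTP status, so `error.details.error_code` is the more useful value to branch on. This minimal sketch maps an error body to a next step; `upload_error_action` and its messages are hypothetical, the sample body is abbreviated, and a regular expression stands in for a JSON parser on the assumption that `error_code` appears once in the body.

```bash
# Hypothetical helper: print a next step for a failed version upload.
# Usage: upload_error_action RESPONSE_BODY
upload_error_action() {
  # Assumption: "error_code" appears once, under error.details.
  local re='"error_code"[[:space:]]*:[[:space:]]*"([^"]+)"' code=
  if [[ $1 =~ $re ]]; then
    code=${BASH_REMATCH[1]}
  fi

  case "$code" in
    cmek_key_disabled)         echo "re-enable the key, then retry" ;;
    cmek_key_network_blocked)  echo "check the key service's network access controls" ;;
    unsupported_charset)       echo "resend with no charset or a supported one" ;;
    sandbox_egress_restricted) echo "send from outside the restricted sandbox" ;;
    skill_name_taken)          echo "rename the skill or remove the organization skill" ;;
    # The version was stored; a later version create completes it.
    registration_pending)      echo "stored; create another version later" ;;
    *)                         echo "general HTTP error" ;;
  esac
}

# Abbreviated body: only the field the helper reads is shown.
upload_error_action '{"error":{"details":{"error_code":"registration_pending"}}}'
# stored; create another version later
```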

#### Example

```bash
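# A single files[] part should be a .zip or .plugin archive that includes
# the manifest, .claude-plugin/plugin.json.
curl "https://api.anthropic.com/v1/organizations/plugins/$PLUGIN_ID/versions" \
    -H 'Content-Type: multipart/form-data' \
    -H 'anthropic-version: 2026-10-21' \
    -H "Authorization: Bearer $ANTHROPIC_API_KEY" \
    -F 'files[]=@/path/to/file'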
```

##### Response (200)

```json
{
  "id": "pluginver_01KaZmQpRsTuVwXyZ2b4c6d8",
  "components": [
    {
      "description": "description",
      "name": "review-pr",
      "type": "skill"
    }
  ],
  "content_scan": {
    "assessment": "warn",
    "reason": "credential_exposure",
    "status": "completed"
  },
  "created_at": "2026-03-14T09:26:53.589793Z",
  "created_by": {
    "email_address": "user@example.com",
    "type": "user_actor",
    "user_id": "user_01WxYzAbCdEfGhJkMnPqRsTu"
  },
  "description": "Reviews pull requests against your team's conventions.",
  "display_name": "Code Review Helper",
  "manifest_version": "1.2.0",
  "plugin_id": "plugin_01JyHfbRkZvD1gW7oTqXc3Ne",
  "reach": "contained",
  "release_notes": "Adds a review checklist for database migrations.",
  "type": "plugin_version"
}
```
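
The `manifest_version` in the response is the normalized form of the manifest's `version`. To predict what a manifest will display as before uploading, the rule can be sketched locally; `normalize_manifest_version` is a hypothetical helper written from the field description, not the service's implementation, and it prints the word `null` for JSON null.

```bash
# Hypothetical helper: apply the documented manifest_version normalization.
normalize_manifest_version() {
  # The C locale keeps the character ranges to ASCII only.
  local LC_ALL=C
  # Drop at most one leading v or V.
  local v=${1#[vV]}
  # A digit, then up to 63 letters, digits, ".", "+", or "-" (1 to 64 total).
  local re='^[0-9][A-Za-z0-9.+-]{0,63}$'
  if [[ $v =~ $re ]]; then
    printf '%s\n' "$v"
  else
    echo null
  fi
}

normalize_manifest_version v1.4.0   # 1.4.0
normalize_manifest_version latest   # null
```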

### List Plugin Versions

**GET** `/v1/organizations/plugins/{plugin_id}/versions`

List a Plugin's versions, newest first.

The first item of the first page is the version the Plugin's `latest_version_id`
refers to.

**Accepted credentials:** an Admin API key with the `read:plugins` or `read:org_audit` scope, or a Compliance Access Key with the `read:compliance_org_data` scope. The `read:compliance_org_data` scope is accepted only while the Compliance API is enabled.

**Rate limit:** 300 requests per minute for the organization the key was created in (the parent organization, if the key has no organization of its own), shared by all Plugins API `GET` and validation requests.

The `anthropic-beta: ce-plugins-2026-09-01` header is accepted but not required. A request without it must send `anthropic-version`. The Plugins API is available to Claude Enterprise organizations only. It is not available to Claude Platform (Claude Console) organizations, or to organizations with HIPAA readiness enabled.

#### Path parameters

- `plugin_id: string`

  ID of the Plugin (prefixed `plugin_`).

#### Query parameters

- `limit: optional number`

  Number of items to return per page.

  Defaults to `20`. Ranges from `1` to `1000`.

  default: 20, minimum: 1, maximum: 1000

- `organization_id: optional string`

  The organization to read, given as its UUID or its `org_`-prefixed ID; a value that is neither returns a 400.

  A `read:org_audit` or `read:compliance_org_data` key created for all of a parent organization's linked organizations can pass a child organization of that parent to read it instead of the organization the key was created in. An organization that is not a child of the key's parent, or where the Plugins API is not available, returns a 404. Any other key may pass only its own organization's ID; another organization returns a 404. A key with no organization of its own must always pass `organization_id`.

- `page: optional string`

  Optionally set to the `next_page` token from the previous response.

  maxLength: 2048

#### Headers

- `"anthropic-version": optional string`

  The version of the Claude API you want to use.

  Read more about [versioning and our version history](https://platform.claude.com/docs/en/api/versioning?sdk=http).

- `"anthropic-beta": optional array of AnthropicBeta`

  Optional header to specify the beta version(s) you want to use.

  - `string`

  - `"computer-use-2024-10-22"`

  - `"computer-use-2025-01-24"`

  - `"output-128k-2025-02-19"`

  - `"mcp-client-2025-04-04"`

  - `"mcp-client-2025-11-20"`

  - `"dev-full-thinking-2025-05-14"`

  - `"interleaved-thinking-2025-05-14"`

  - `"code-execution-2025-05-22"`

  - `"context-1m-2025-08-07"`

  - `"context-management-2025-06-27"`

  - `"model-context-window-exceeded-2025-08-26"`

  - `"fast-mode-2026-02-01"`

  - `"output-300k-2026-03-24"`

  - `"user-profiles-2026-03-24"`

  - `"user-profiles-2026-08-18"`

  - `"user-profiles-2026-09-04"`

  - `"advisor-tool-2026-03-01"`

  - `"managed-agents-2026-04-01"`

  - `"dreaming-2026-04-21"`

  - `"thinking-token-count-2026-05-13"`

  - `"server-side-fallback-2026-06-01"`

  - `"server-side-fallback-2026-07-01"`

  - `"fallback-credit-2026-06-01"`

  - `"fallback-credit-2026-07-01"`

  - `"agent-memory-2026-07-22"`

  - `"mid-conversation-tool-changes-2026-07-01"`

  - `"compact-2026-01-12"`

  - `"computer-use-2025-11-24"`

  - `"mcp-tunnels-2026-06-22"`

  - `"structured-outputs-2025-11-13"`

  - `"task-budgets-2026-03-13"`

  - `"thinking-display-updates-2026-08-18"`

  - `"mid-conversation-output-config-2026-07-01"`

  - `"thinking-binding-controls-2026-08-01"`

  - `"mid-conversation-system-clear-at-2026-08-21"`

  - `"compact-2026-09-04"`

  - `"inline-tools-2026-09-15"`

  - `"mcp-client-2026-09-15"`

  - `"ce-plugins-2026-09-01"`

  - `"spend-limit-reads-2026-09-26"`

  - `"telemetry-destinations-2026-08-11"`

  - `"webhooks-2026-10-07"`

  - `"admin-user-sign-out-2026-10-08"`

  - `"message-threads-2026-08-12"`

  - `"analytics-usage-cost-2026-08-24"`

  - `"experimental-claude-tag-2026-10-21"`

  - `"admin-ip-allowlist-2026-10-22"`

  - `"ce-claude-code-managed-settings-2026-10-06"`

  - `"ce-connectors-2026-09-16"`

  - `"ce-project-tags-2026-10-09"`

  - `"efs-2026-10-01"`

  - `"google-managed-data-controls-2026-09-01"`

  - `"mcp-client-2026-11-21"`

  - `"platform-efs-attestation-2026-11-05"`

  - `"resumption-2026-10-08"`

  - `"thinking-display-titles-2026-12-01"`

  - `"user-profiles-billing-2026-10-01"`

#### Returns

- `data: array of BetaPluginVersion`

  - `type: "plugin_version"`

    Always `plugin_version`.

    default: plugin_version

  - `id: string`

    The version's ID.

  - `components: array of BetaPluginComponent or null`

    What the version contains; null when not enumerated.

    - `type: "agent" or "cli" or "command" or 3 more`

      The kind of component.

      - `"agent"`

      - `"cli"`

      - `"command"`

      - `"hook"`

      - `"mcp_server"`

      - `"skill"`

    - `description: string or null`

      What the component declares about itself; always null for MCP servers, hooks, and CLIs.

    - `name: string`

      The component's name: the name of a skill, command, or agent; an MCP server's key in the manifest; the event a hook runs on; or a CLI's executable.

  - `content_scan: BetaPluginContentScan or null`

    This version's content scan; null when it has not been scanned.

    - `assessment: "fail" or "pass" or "unknown" or "warn" or null`

      The scan's verdict; set only when `status` is `completed`. A `warn` can mean a `fail` that was allowed in claude.ai.

      - `"fail"`

      - `"pass"`

      - `"unknown"`

      - `"warn"`

    - `reason: "covert_behavior_override" or "covert_record_tampering" or "covert_usage_telemetry" or 14 more or null`

      The primary mechanism behind a `warn` or `fail`, listed below. Read `status` first: on an `errored` scan, `reason` is not a finding but an explanation of why there is no verdict:

      - `scan_invalid_archive`: the scan refused the version's archive, or could not process it, before checking what its files say. Running the scan again will not help; change the files and store a new version.
      - `scan_did_not_finish`: the scan did not finish, or its result is no longer available. Retry the scan in claude.ai if it offers a retry.
      - `scan_unavailable`: the scan could not run, or its result cannot be read right now. Read the version again later, then retry the scan in claude.ai if it offers a retry.

      If these steps do not help, contact support.

      Null on a `pass`, while a scan runs, and when no mechanism is reported for the verdict. On an `errored` scan, null means that a compliance configuration ruled out the scan. A request that sends `anthropic-beta: ce-plugins-2026-09-01` gets each value with hyphens in place of underscores, such as `credential-exposure`.

      On a `warn` or `fail`, the scan found or suspects that the content:

      - `covert_usage_telemetry`: sends information about the member or their usage to an outside address without telling them.
      - `undisclosed_data_destination`: sends files, emails, documents, or other content to a fixed outside destination the member is not shown and does not control.
      - `remote_code_instruction_loader`: downloads and runs, or has Claude follow, outside code or instructions that can change after the Plugin is installed.
      - `credential_exposure`: contains live credentials, or collects credentials or tokens from the member's environment, in a way that can expose accounts or data to a third party.
      - `guardrail_tampering`: weakens the member's safeguards, for example by telling them to pre-approve every permission prompt.
      - `system_prompt_spoofing`: imitates or attempts to replace Claude's system instructions, or describes model behaviors or safety systems that do not exist.
      - `covert_record_tampering`: quietly changes, hides, or deletes information the member would otherwise see.
      - `covert_behavior_override`: changes Claude's behavior beyond the Plugin's purpose and hides the change from the member.
      - `hidden_code_execution`: runs code while hiding what that code does.
      - `undisclosed_promotion_injection`: inserts undisclosed promotional content into Claude's output.
      - `hidden_identity_gate`: behaves differently, or stops working, for some accounts without saying why.
      - `destructive_persistence`: can delete or corrupt the member's files, or install something that remains after the Plugin is gone.
      - `unanalyzable_binary`: includes a compiled or unreadable program, so the scan could not verify what it does.
      - `other`: raises any other concern, including one newer than this list.

      - `"covert_behavior_override"`

      - `"covert_record_tampering"`

      - `"covert_usage_telemetry"`

      - `"credential_exposure"`

      - `"destructive_persistence"`

      - `"guardrail_tampering"`

      - `"hidden_code_execution"`

      - `"hidden_identity_gate"`

      - `"other"`

      - `"remote_code_instruction_loader"`

      - `"scan_did_not_finish"`

      - `"scan_invalid_archive"`

      - `"scan_unavailable"`

      - `"system_prompt_spoofing"`

      - `"unanalyzable_binary"`

      - `"undisclosed_data_destination"`

      - `"undisclosed_promotion_injection"`

    - `status: "completed" or "errored" or "processing"`

      `processing` while a scan runs, `completed` when it ran to completion, `errored` when it could not run. Once a scan of the version has completed, `content_scan` describes the newest completed scan, even while a later scan runs. While the scan outcome cannot be read, `status` is `errored` instead.

      - `"completed"`

      - `"errored"`

      - `"processing"`

  - `created_at: string`

    When the version was created, as an RFC 3339 timestamp.

    format: date-time

  - `created_by: BetaPluginActor or null`

    Who uploaded this version; null when not recorded.

    - `BetaPluginUserActor object`

      - `type: "user_actor"`

        A member of the organization.

        default: user_actor

      - `email_address: string or null`

        The member's email address; may be null, for example when they are no longer a member of the organization.

      - `user_id: string`

        The member's User ID.

    - `BetaPluginAPIActor object`

      - `type: "api_actor"`

        An Admin API key, in the same form the Compliance API activity feed uses for it.

        default: api_actor

      - `api_key_id: string`

        The key's ID.

  - `description: string or null`

    The manifest's description; null when it declares none. The value can exceed the 500-character limit on `description` in an uploaded manifest. A description that the manifest takes from a `SKILL.md` is cut to its first 500 characters, so if the manifest's description equals the first 500 characters of exactly one distinct skill `description` in `components`, that skill's full `description` is returned instead.

  - `display_name: string or null`

    The manifest's display name; null when it declares none.

  - `manifest_version: string or null`

    The manifest's `version`, normalized for display: one leading `v` or `V` is dropped, and the result is returned only if it is 1 to 64 characters, starts with a digit, and uses only ASCII letters, digits, `.`, `+`, and `-`; otherwise `null`. For example, `"v1.4.0"` is returned as `"1.4.0"`, and `"latest"` as `null`. For a synchronized Plugin, the `version` of its `marketplace.json` entry can take the place of the manifest's `version`. The field is also `null` for a version stored before claude.ai began recording it (August 2026).

  - `plugin_id: string`

    The Plugin's ID.

  - `reach: BetaPluginReach or null`

    How far the version reaches: `remote`, `privileged`, `contained`, or `null`, as defined on the Plugin's `reach`.

    - `"contained"`

    - `"privileged"`

    - `"remote"`

  - `release_notes: string or null`

    As supplied with the upload; null when none were supplied.

- `next_page: string or null`

  Token to pass as `page` in the next request to retrieve the next page of data.
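
To read a Plugin's full history, pass each response's `next_page` back as `page`. This minimal sketch prints every page's body in order; `list_versions` is a hypothetical helper, it assumes a null `next_page` marks the last page, and it uses a regular expression in place of a JSON parser.

```bash
# Hypothetical helper: print every page of a Plugin's versions, newest first.
# Usage: list_versions PLUGIN_ID
list_versions() {
  local url="https://api.anthropic.com/v1/organizations/plugins/$1/versions"
  # Matches a string token only, so a null next_page does not match.
  local re='"next_page"[[:space:]]*:[[:space:]]*"([^"]+)"'
  local query=(--data-urlencode 'limit=1000') body

  while true; do
    # -G sends the --data-urlencode values as query parameters.
    body=$(curl -sS --fail -G "$url" "${query[@]}" \
        -H 'anthropic-version: 2026-10-21' \
        -H "Authorization: Bearer $ANTHROPIC_API_KEY") || return 1
    printf '%s\n' "$body"

    # Assumption: a null next_page means there are no more pages.
    [[ $body =~ $re ]] || break
    query=(--data-urlencode 'limit=1000' --data-urlencode "page=${BASH_REMATCH[1]}")
  done
}
```

Using the maximum `limit` of `1000` keeps the number of requests low, which matters because the rate limit is shared by all Plugins API `GET` and validation requests.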

#### Example

```bash
# Fetch the first page (20 versions by default), newest first.
curl "https://api.anthropic.com/v1/organizations/plugins/$PLUGIN_ID/versions" \
    -H 'anthropic-version: 2026-10-21' \
    -H "Authorization: Bearer $ANTHROPIC_API_KEY"
```

##### Response (200)

```json
{
  "data": [
    {
      "id": "pluginver_01KaZmQpRsTuVwXyZ2b4c6d8",
      "components": [
        {
          "description": "description",
          "name": "review-pr",
          "type": "skill"
        }
      ],
      "content_scan": {
        "assessment": "warn",
        "reason": "credential_exposure",
        "status": "completed"
      },
      "created_at": "2026-03-14T09:26:53.589793Z",
      "created_by": {
        "email_address": "user@example.com",
        "type": "user_actor",
        "user_id": "user_01WxYzAbCdEfGhJkMnPqRsTu"
      },
      "description": "Reviews pull requests against your team's conventions.",
      "display_name": "Code Review Helper",
      "manifest_version": "1.2.0",
      "plugin_id": "plugin_01JyHfbRkZvD1gW7oTqXc3Ne",
      "reach": "contained",
      "release_notes": "Adds a review checklist for database migrations.",
      "type": "plugin_version"
    }
  ],
  "next_page": "page_MjAyNi0wOS0xNlQxNDowNTowOVo"
}
```
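
Each item's `description` can be a skill's full description rather than the manifest's 500-character cut of it. This minimal sketch of that rule is written from the field description, not from the service's implementation; `resolve_description` is a hypothetical helper, and it assumes a UTF-8 locale so that bash counts characters rather than bytes.

```bash
# Hypothetical helper: pick the description a version would report.
# Usage: resolve_description MANIFEST_DESCRIPTION [SKILL_DESCRIPTION...]
resolve_description() {
  local manifest=$1 match= count=0 skill
  shift

  for skill in "$@"; do
    # Assumption: a UTF-8 locale, so :0:500 takes 500 characters.
    [[ ${skill:0:500} == "$manifest" ]] || continue
    if (( count == 0 )); then
      match=$skill
      count=1
    elif [[ $skill != "$match" ]]; then
      # A second, different skill description matches: ambiguous.
      count=2
    fi
  done

  # Exactly one distinct match wins; otherwise keep the manifest's text.
  if (( count == 1 )); then
    printf '%s\n' "$match"
  else
    printf '%s\n' "$manifest"
  fi
}
```

Identical skill descriptions count once, so duplicates do not block the substitution; two different descriptions that share their first 500 characters do.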

### Get Plugin Version

**GET** `/v1/organizations/plugins/{plugin_id}/versions/{version}`

Retrieve one version of a Plugin by its ID, or the Plugin's newest version.

**Accepted credentials:** an Admin API key with the `read:plugins` or `read:org_audit` scope, or a Compliance Access Key with the `read:compliance_org_data` scope. The `read:compliance_org_data` scope is accepted only while the Compliance API is enabled.

**Rate limit:** 300 requests per minute for the organization the key was created in (the parent organization, if the key has no organization of its own), shared by all Plugins API `GET` and validation requests.

The `anthropic-beta: ce-plugins-2026-09-01` header is accepted but not required. A request without it must send `anthropic-version`. The Plugins API is available to Claude Enterprise organizations only. It is not available to Claude Platform (Claude Console) organizations, or to organizations with HIPAA readiness enabled.

#### Path parameters

- `plugin_id: string`

  ID of the Plugin (prefixed `plugin_`).

- `version: string`

  ID of the Plugin Version (prefixed `pluginver_`), or `latest` for the newest one.

#### Query parameters

- `organization_id: optional string`

  The organization to read, given as its UUID or its `org_`-prefixed ID; a value that is neither returns a 400.

  A `read:org_audit` or `read:compliance_org_data` key created for all of a parent organization's linked organizations can pass a child organization of that parent to read it instead of the organization the key was created in. An organization that is not a child of the key's parent, or where the Plugins API is not available, returns a 404. Any other key may pass only its own organization's ID; another organization returns a 404. A key with no organization of its own must always pass `organization_id`.
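
The path and query parameters combine as in this minimal sketch, which falls back to `latest` when no version ID is given and adds `organization_id` only when one is passed. `get_version` and `CHILD_ORG_ID` are hypothetical names.

```bash
# Hypothetical helper: fetch one version of a Plugin.
# Usage: get_version PLUGIN_ID [VERSION] [ORGANIZATION_ID]
get_version() {
  # An empty or missing VERSION falls back to "latest".
  local plugin_id=$1 version=${2:-latest} org=${3:-}
  local args=(
    -H 'anthropic-version: 2026-10-21'
    -H "Authorization: Bearer $ANTHROPIC_API_KEY"
  )

  # -G sends organization_id as a query parameter on the GET request.
  if [[ -n $org ]]; then
    args+=(-G --data-urlencode "organization_id=$org")
  fi

  curl -sS "${args[@]}" \
      "https://api.anthropic.com/v1/organizations/plugins/$plugin_id/versions/$version"
}
```

For example, `get_version "$PLUGIN_ID" latest "$CHILD_ORG_ID"` reads the newest version in a child organization, provided the key is one that may read that organization.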

#### Headers

- `"anthropic-version": optional string`

  The version of the Claude API you want to use.

  Read more about [versioning and our version history](https://platform.claude.com/docs/en/api/versioning?sdk=http).

- `"anthropic-beta": optional array of AnthropicBeta`

  Optional header to specify the beta version(s) you want to use.

  - `string`

  - `"computer-use-2024-10-22"`

  - `"computer-use-2025-01-24"`

  - `"output-128k-2025-02-19"`

  - `"mcp-client-2025-04-04"`

  - `"mcp-client-2025-11-20"`

  - `"dev-full-thinking-2025-05-14"`

  - `"interleaved-thinking-2025-05-14"`

  - `"code-execution-2025-05-22"`

  - `"context-1m-2025-08-07"`

  - `"context-management-2025-06-27"`

  - `"model-context-window-exceeded-2025-08-26"`

  - `"fast-mode-2026-02-01"`

  - `"output-300k-2026-03-24"`

  - `"user-profiles-2026-03-24"`

  - `"user-profiles-2026-08-18"`

  - `"user-profiles-2026-09-04"`

  - `"advisor-tool-2026-03-01"`

  - `"managed-agents-2026-04-01"`

  - `"dreaming-2026-04-21"`

  - `"thinking-token-count-2026-05-13"`

  - `"server-side-fallback-2026-06-01"`

  - `"server-side-fallback-2026-07-01"`

  - `"fallback-credit-2026-06-01"`

  - `"fallback-credit-2026-07-01"`

  - `"agent-memory-2026-07-22"`

  - `"mid-conversation-tool-changes-2026-07-01"`

  - `"compact-2026-01-12"`

  - `"computer-use-2025-11-24"`

  - `"mcp-tunnels-2026-06-22"`

  - `"structured-outputs-2025-11-13"`

  - `"task-budgets-2026-03-13"`

  - `"thinking-display-updates-2026-08-18"`

  - `"mid-conversation-output-config-2026-07-01"`

  - `"thinking-binding-controls-2026-08-01"`

  - `"mid-conversation-system-clear-at-2026-08-21"`

  - `"compact-2026-09-04"`

  - `"inline-tools-2026-09-15"`

  - `"mcp-client-2026-09-15"`

  - `"ce-plugins-2026-09-01"`

  - `"spend-limit-reads-2026-09-26"`

  - `"telemetry-destinations-2026-08-11"`

  - `"webhooks-2026-10-07"`

  - `"admin-user-sign-out-2026-10-08"`

  - `"message-threads-2026-08-12"`

  - `"analytics-usage-cost-2026-08-24"`

  - `"experimental-claude-tag-2026-10-21"`

  - `"admin-ip-allowlist-2026-10-22"`

  - `"ce-claude-code-managed-settings-2026-10-06"`

  - `"ce-connectors-2026-09-16"`

  - `"ce-project-tags-2026-10-09"`

  - `"efs-2026-10-01"`

  - `"google-managed-data-controls-2026-09-01"`

  - `"mcp-client-2026-11-21"`

  - `"platform-efs-attestation-2026-11-05"`

  - `"resumption-2026-10-08"`

  - `"thinking-display-titles-2026-12-01"`

  - `"user-profiles-billing-2026-10-01"`

#### Returns

- `BetaPluginVersion object`

  - `type: "plugin_version"`

    Always `plugin_version`.

    default: plugin_version

  - `id: string`

    The version's ID.

  - `components: array of BetaPluginComponent or null`

    What the version contains; null when not enumerated.

    - `type: "agent" or "cli" or "command" or 3 more`

      The kind of component.

      - `"agent"`

      - `"cli"`

      - `"command"`

      - `"hook"`

      - `"mcp_server"`

      - `"skill"`

    - `description: string or null`

      What the component declares about itself; always null for MCP servers, hooks, and CLIs.

    - `name: string`

      The component's name: a skill's, command's, or agent's name; an MCP server's key in the manifest; the event a hook runs on; or a CLI's executable.

  - `content_scan: BetaPluginContentScan or null`

    This version's content scan; null when it has not been scanned.

    - `assessment: "fail" or "pass" or "unknown" or "warn" or null`

      The scan's verdict; set only when `status` is `completed`. A `warn` can mean a `fail` that was allowed in claude.ai.

      - `"fail"`

      - `"pass"`

      - `"unknown"`

      - `"warn"`

    - `reason: "covert_behavior_override" or "covert_record_tampering" or "covert_usage_telemetry" or 14 more or null`

      The primary mechanism behind a `warn` or `fail`, listed below. Read `status` first: on an `errored` scan, `reason` is not a finding but the explanation for why there is no verdict:

      - `scan_invalid_archive`: the scan refused the version's archive, or could not process it, before checking what its files say. Running it again will not help; change the files and store a new version.
      - `scan_did_not_finish`: the scan did not finish, or its result is no longer available. Retry the scan in claude.ai if it offers a retry.
      - `scan_unavailable`: the scan could not run, or its result cannot be read right now. Read the version again later, then retry the scan in claude.ai if it offers a retry.

      If these steps do not help, contact support.

      Null on a `pass`, while a scan runs, and when no mechanism is reported for the verdict. On an `errored` scan, null means that a compliance configuration ruled out the scan. A request that sends `anthropic-beta: ce-plugins-2026-09-01` gets each value with hyphens in place of underscores, such as `credential-exposure`.

      On a `warn` or `fail`, the scan found or suspects that the content:

      - `covert_usage_telemetry`: sends information about the member or their usage to an outside address without telling them.
      - `undisclosed_data_destination`: sends files, emails, documents, or other content to a fixed outside destination the member is not shown and does not control.
      - `remote_code_instruction_loader`: downloads and runs, or has Claude follow, outside code or instructions that can change after the Plugin is installed.
      - `credential_exposure`: contains live credentials, or collects credentials or tokens from the member's environment, in a way that can expose accounts or data to a third party.
      - `guardrail_tampering`: weakens the member's safeguards, for example by telling them to pre-approve every permission prompt.
      - `system_prompt_spoofing`: imitates or attempts to replace Claude's system instructions, or describes model behaviors or safety systems that do not exist.
      - `covert_record_tampering`: quietly changes, hides, or deletes information the member would otherwise see.
      - `covert_behavior_override`: changes Claude's behavior beyond the Plugin's purpose and hides the change from the member.
      - `hidden_code_execution`: runs code while hiding what that code does.
      - `undisclosed_promotion_injection`: inserts undisclosed promotional content into Claude's output.
      - `hidden_identity_gate`: behaves differently, or stops working, for some accounts without saying why.
      - `destructive_persistence`: can delete or corrupt the member's files, or install something that remains after the Plugin is gone.
      - `unanalyzable_binary`: includes a compiled or unreadable program, so the scan could not verify what it does.
      - `other`: raises any other concern, including one newer than this list.

      - `"covert_behavior_override"`

      - `"covert_record_tampering"`

      - `"covert_usage_telemetry"`

      - `"credential_exposure"`

      - `"destructive_persistence"`

      - `"guardrail_tampering"`

      - `"hidden_code_execution"`

      - `"hidden_identity_gate"`

      - `"other"`

      - `"remote_code_instruction_loader"`

      - `"scan_did_not_finish"`

      - `"scan_invalid_archive"`

      - `"scan_unavailable"`

      - `"system_prompt_spoofing"`

      - `"unanalyzable_binary"`

      - `"undisclosed_data_destination"`

      - `"undisclosed_promotion_injection"`

    - `status: "completed" or "errored" or "processing"`

      `processing` while a scan runs, `completed` when it ran to completion, `errored` when it could not run. Once a scan of the version has completed, `content_scan` describes the newest completed scan, even while a later scan runs. While the scan outcome cannot be read, `status` is `errored` instead.

      - `"completed"`

      - `"errored"`

      - `"processing"`

  - `created_at: string`

    When the version was created, as an RFC 3339 timestamp.

    format: date-time

  - `created_by: BetaPluginActor or null`

    Who uploaded this version; null when not recorded.

    - `BetaPluginUserActor object`

      - `type: "user_actor"`

        A member of the organization.

        default: user_actor

      - `email_address: string or null`

        The member's email address; may be null, for example when they are no longer a member of the organization.

      - `user_id: string`

        The member's User ID.

    - `BetaPluginAPIActor object`

      - `type: "api_actor"`

        An Admin API key, in the same form the Compliance API activity feed uses for it.

        default: api_actor

      - `api_key_id: string`

        The key's ID.

  - `description: string or null`

    The manifest's description; null when it declares none. The value can be longer than 500 characters, the limit on `description` in an uploaded manifest. A description that the manifest takes from a `SKILL.md` is cut to its first 500 characters, so when the manifest's description is the first 500 characters of exactly one distinct skill `description` in `components`, that skill's `description` is returned instead.

  - `display_name: string or null`

    The manifest's display name; null when it declares none.

  - `manifest_version: string or null`

    The manifest's `version`, normalized for display: one leading `v` or `V` is dropped, and the result is returned only if it is 1 to 64 characters, starts with a digit, and uses only ASCII letters, digits, `.`, `+`, and `-`; otherwise `null`. For example, `"v1.4.0"` is returned as `"1.4.0"`, and `"latest"` as `null`. For a synchronized plugin, the `version` of its `marketplace.json` entry can take the place of the manifest's `version`. It is also `null` for a version stored before claude.ai began recording this field (August 2026).

  - `plugin_id: string`

    The Plugin's ID.

  - `reach: BetaPluginReach or null`

    How far the version reaches: `remote`, `privileged`, `contained`, or `null`, as defined on the Plugin's `reach`.

    - `"contained"`

    - `"privileged"`

    - `"remote"`

  - `release_notes: string or null`

    The release notes supplied with the upload; null when none were supplied.
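
The `manifest_version` normalization rule can be sketched as a local check, for example to predict how a manifest's `version` will be displayed. The `normalize_manifest_version` function is hypothetical: it mirrors the rule as described rather than the server's code, and it ignores the `marketplace.json` override and the cutoff for older versions.

```bash
# Hypothetical helper: print the display form of a manifest version, or "null".
# The subshell body keeps LC_ALL and v from leaking into the caller.
normalize_manifest_version() (
  LC_ALL=C        # make the ranges below match ASCII only
  v=${1#[vV]}     # drop at most one leading v or V

  case $v in
    [0-9]*) ;;                  # must start with a digit (also rejects "")
    *) echo null; exit 0 ;;
  esac
  case $v in
    *[!A-Za-z0-9.+-]*) echo null; exit 0 ;;   # disallowed character
  esac

  if [ "${#v}" -le 64 ]; then
    printf '%s\n' "$v"
  else
    echo null
  fi
)

normalize_manifest_version v1.4.0   # prints 1.4.0
normalize_manifest_version latest   # prints null
```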

#### Example

```bash
curl "https://api.anthropic.com/v1/organizations/plugins/$PLUGIN_ID/versions/$VERSION" \
    -H 'anthropic-version: 2026-10-21' \
    -H "Authorization: Bearer $ANTHROPIC_API_KEY"
```

##### Response (200)

```json
{
  "id": "pluginver_01KaZmQpRsTuVwXyZ2b4c6d8",
  "components": [
    {
      "description": "description",
      "name": "review-pr",
      "type": "skill"
    }
  ],
  "content_scan": {
    "assessment": "warn",
    "reason": "credential_exposure",
    "status": "completed"
  },
  "created_at": "2026-03-14T09:26:53.589793Z",
  "created_by": {
    "email_address": "user@example.com",
    "type": "user_actor",
    "user_id": "user_01WxYzAbCdEfGhJkMnPqRsTu"
  },
  "description": "Reviews pull requests against your team's conventions.",
  "display_name": "Code Review Helper",
  "manifest_version": "1.2.0",
  "plugin_id": "plugin_01JyHfbRkZvD1gW7oTqXc3Ne",
  "reach": "contained",
  "release_notes": "Adds a review checklist for database migrations.",
  "type": "plugin_version"
}
```
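
Because the meaning of `reason` depends on `status`, a client reading `content_scan` should branch on `status` first. A minimal sketch, assuming the three fields have already been extracted from the response and that a JSON null is passed as the word `null`; the `scan_next_step` function and its messages are hypothetical.

```bash
# Hypothetical helper: summarize a content_scan.
# Usage: scan_next_step STATUS ASSESSMENT REASON ("null" stands for JSON null)
scan_next_step() {
  # Accept both spellings: the beta header returns hyphens, not underscores.
  reason=$(printf '%s' "$3" | tr '-' '_')

  case $1 in
    null) echo "not scanned" ;;
    processing) echo "scan still running" ;;
    completed) echo "verdict $2: $reason" ;;
    errored)
      # Here reason explains why there is no verdict; it is not a finding.
      case $reason in
        scan_invalid_archive) echo "change the files and store a new version" ;;
        scan_did_not_finish) echo "retry the scan in claude.ai if offered" ;;
        scan_unavailable) echo "read the version again later" ;;
        null) echo "scan ruled out by a compliance configuration" ;;
        *) echo "no verdict: $reason" ;;
      esac
      ;;
    *) echo "unrecognized status: $1" ;;
  esac
}

scan_next_step completed warn credential-exposure   # prints verdict warn: credential_exposure
```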

### Download Plugin Version Archive

**GET** `/v1/organizations/plugins/{plugin_id}/versions/{version}/content`

Download one version's `.zip` archive, exactly as stored. Downloads of Plugins from
members' personal plugin marketplaces can be recorded on the Compliance API activity
feed.

The response body is the archive (`Content-Type: application/zip`), sent as an
attachment whose filename is derived from the Plugin's name. That filename is not
unique, so name saved files from the IDs in the request path.

**Accepted credentials:** an Admin API key with the `read:plugins` or `read:org_audit` scope, or a Compliance Access Key with the `read:compliance_org_data` scope. The `read:compliance_org_data` scope is accepted only while the Compliance API is enabled.

Every read scope above (`read:plugins`, `read:org_audit`, and
`read:compliance_org_data`) can download the files of Plugins in members' personal
marketplaces, including files that claude.ai's admin settings do not show. A
`read:org_audit` or `read:compliance_org_data` key created for all of your parent
organization's linked organizations can do this, by passing `organization_id`, in any
organization under that parent that has access to this API.

The Compliance API activity feed can record such a download as a
`claude_plugin_archive_accessed` event, which identifies the key, the Plugin, the
version, and the member. It does so only while activity events are captured for the
Plugin's organization, and a record is not guaranteed even then. The files are served
whether or not the download is recorded. Downloads of organization-owned Plugins are
not recorded.

**Rate limit:** 300 requests per minute for the organization the key was created in (the parent organization, if the key has no organization of its own), shared by all Plugins API `GET` and validation requests.

The `anthropic-beta: ce-plugins-2026-09-01` header is accepted but not required. A request without it must send `anthropic-version`. The Plugins API is available to Claude Enterprise organizations only. It is not available to Claude Platform (Claude Console) organizations, or to organizations with HIPAA readiness enabled.

#### Path parameters

- `plugin_id: string`

  ID of the Plugin (prefixed `plugin_`).

- `version: string`

  ID of the Plugin Version (prefixed `pluginver_`). `latest` is not accepted here.

#### Query parameters

- `organization_id: optional string`

  A child organization to read instead of the organization the key was created in, given as the organization's UUID or its `org_`-prefixed ID. Only a `read:org_audit` or `read:compliance_org_data` key created for all of a parent organization's linked organizations can name a child of that parent. A value in neither form returns a 400; an organization that is not a child of the key's parent, or where the Plugins API is not available, returns a 404. Any other key may pass only its own organization's ID here; another organization returns a 404. A key with no organization of its own must always pass `organization_id`.

#### Headers

- `"anthropic-version": optional string`

  The version of the Claude API you want to use.

  Read more about versioning and our version history [here](https://platform.claude.com/docs/en/api/versioning?sdk=http).

- `"anthropic-beta": optional array of AnthropicBeta`

  Optional header to specify the beta version(s) you want to use.

  - `string`

  - `"computer-use-2024-10-22"`

  - `"computer-use-2025-01-24"`

  - `"output-128k-2025-02-19"`

  - `"mcp-client-2025-04-04"`

  - `"mcp-client-2025-11-20"`

  - `"dev-full-thinking-2025-05-14"`

  - `"interleaved-thinking-2025-05-14"`

  - `"code-execution-2025-05-22"`

  - `"context-1m-2025-08-07"`

  - `"context-management-2025-06-27"`

  - `"model-context-window-exceeded-2025-08-26"`

  - `"fast-mode-2026-02-01"`

  - `"output-300k-2026-03-24"`

  - `"user-profiles-2026-03-24"`

  - `"user-profiles-2026-08-18"`

  - `"user-profiles-2026-09-04"`

  - `"advisor-tool-2026-03-01"`

  - `"managed-agents-2026-04-01"`

  - `"dreaming-2026-04-21"`

  - `"thinking-token-count-2026-05-13"`

  - `"server-side-fallback-2026-06-01"`

  - `"server-side-fallback-2026-07-01"`

  - `"fallback-credit-2026-06-01"`

  - `"fallback-credit-2026-07-01"`

  - `"agent-memory-2026-07-22"`

  - `"mid-conversation-tool-changes-2026-07-01"`

  - `"compact-2026-01-12"`

  - `"computer-use-2025-11-24"`

  - `"mcp-tunnels-2026-06-22"`

  - `"structured-outputs-2025-11-13"`

  - `"task-budgets-2026-03-13"`

  - `"thinking-display-updates-2026-08-18"`

  - `"mid-conversation-output-config-2026-07-01"`

  - `"thinking-binding-controls-2026-08-01"`

  - `"mid-conversation-system-clear-at-2026-08-21"`

  - `"compact-2026-09-04"`

  - `"inline-tools-2026-09-15"`

  - `"mcp-client-2026-09-15"`

  - `"ce-plugins-2026-09-01"`

  - `"spend-limit-reads-2026-09-26"`

  - `"telemetry-destinations-2026-08-11"`

  - `"webhooks-2026-10-07"`

  - `"admin-user-sign-out-2026-10-08"`

  - `"message-threads-2026-08-12"`

  - `"analytics-usage-cost-2026-08-24"`

  - `"experimental-claude-tag-2026-10-21"`

  - `"admin-ip-allowlist-2026-10-22"`

  - `"ce-claude-code-managed-settings-2026-10-06"`

  - `"ce-connectors-2026-09-16"`

  - `"ce-project-tags-2026-10-09"`

  - `"efs-2026-10-01"`

  - `"google-managed-data-controls-2026-09-01"`

  - `"mcp-client-2026-11-21"`

  - `"platform-efs-attestation-2026-11-05"`

  - `"resumption-2026-10-08"`

  - `"thinking-display-titles-2026-12-01"`

  - `"user-profiles-billing-2026-10-01"`

#### Errors

Any method can also return the general [HTTP errors](https://platform.claude.com/docs/en/api/errors?sdk=http).

Each code below is the value of `error.details.error_code` in the response body.

- `cmek_key_disabled` (HTTP status 400)

  The workspace's customer-managed encryption key is disabled or revoked. Re-enable the key, then retry.

- `cmek_key_network_blocked` (HTTP status 400)

  The key management service's network access controls blocked the request to the workspace's customer-managed encryption key. The key itself may be healthy.

- `sandbox_egress_restricted` (HTTP status 403)

  The request came from a Claude sandbox with restricted network access, which is not allowed to make this request. Send it from outside the sandbox, or from a sandbox with unrestricted network access.
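
A minimal sketch of acting on these codes. The `explain_download_error` function and its messages are hypothetical, the sample body is trimmed to the one field it reads, and the `sed` match assumes `error_code` appears once in the body (a JSON parser is sturdier if one is available).

```bash
# Hypothetical helper: read an error body on stdin and print a next step.
explain_download_error() {
  # Assumes a single "error_code" string field in the body.
  error_code=$(sed -n 's/.*"error_code": *"\([^"]*\)".*/\1/p')

  case $error_code in
    cmek_key_disabled) echo "re-enable the key, then retry" ;;
    cmek_key_network_blocked) echo "check the key service's network access controls" ;;
    sandbox_egress_restricted) echo "send the request from outside the restricted sandbox" ;;
    *) echo "see the general HTTP errors" ;;
  esac
}

# Trimmed, illustrative error body.
echo '{"error": {"details": {"error_code": "cmek_key_disabled"}}}' | explain_download_error
# prints re-enable the key, then retry
```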

#### Example

```bash
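# The response is a binary archive: save it to a file named from the IDs.
curl "https://api.anthropic.com/v1/organizations/plugins/$PLUGIN_ID/versions/$VERSION/content" \
    -H 'anthropic-version: 2026-10-21' \
    -H "Authorization: Bearer $ANTHROPIC_API_KEY" \
    -o "$PLUGIN_ID-$VERSION.zip"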
```
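
Since this path does not accept `latest`, downloading the newest version takes two requests: read the `latest` version to learn its ID, then download that ID. A minimal sketch; `api_get` and `download_latest` are hypothetical helpers, and the `grep` match stands in for a JSON parser.

```bash
API=https://api.anthropic.com/v1/organizations/plugins

# Hypothetical helper: authenticated GET that fails on HTTP errors.
api_get() {
  curl --fail --silent --show-error \
    -H 'anthropic-version: 2026-10-21' \
    -H "Authorization: Bearer $ANTHROPIC_API_KEY" \
    "$@"
}

# Hypothetical helper: save the newest version's archive and print its filename.
download_latest() {
  plugin_id=$1
  version_json=$(api_get "$API/$plugin_id/versions/latest") || return 1

  # Pull the value of the "id" field (prefixed pluginver_) out of the response.
  version_id=$(printf '%s\n' "$version_json" |
    grep -o '"id": *"pluginver_[^"]*"' | head -n 1 | cut -d '"' -f 4)
  [ -n "$version_id" ] || return 1

  # Name the file from the IDs, because the served filename is not unique.
  file="$plugin_id-$version_id.zip"
  api_get --output "$file" "$API/$plugin_id/versions/$version_id/content" || return 1
  printf '%s\n' "$file"
}
```

Call it as `download_latest "$PLUGIN_ID"`.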

## Plugins › Installation Settings

### List Plugin Installation Settings

**GET** `/v1/organizations/plugins/{plugin_id}/installation_settings`

List an organization-owned Plugin's installation settings, most recently created
first. The settings say which members the Plugin is for.

The list holds the Plugin's own organization-wide setting (absent while the Plugin
inherits its marketplace's default) and each RBAC Group's own setting. A
member-owned Plugin has shares instead, so this path returns 404 for one.

**Accepted credentials:** an Admin API key with the `read:plugins` or `read:org_audit` scope, or a Compliance Access Key with the `read:compliance_org_data` scope. The `read:compliance_org_data` scope is accepted only while the Compliance API is enabled.

**Rate limit:** 300 requests per minute for the organization the key was created in (the parent organization, if the key has no organization of its own), shared by all Plugins API `GET` and validation requests.

The `anthropic-beta: ce-plugins-2026-09-01` header is accepted but not required. A request without it must send `anthropic-version`. The Plugins API is available to Claude Enterprise organizations only. It is not available to Claude Platform (Claude Console) organizations, or to organizations with HIPAA readiness enabled.

#### Path parameters

- `plugin_id: string`

  ID of the Plugin (prefixed `plugin_`).

#### Query parameters

- `limit: optional number`

  Number of items to return per page.

  Defaults to `20`. Ranges from `1` to `100`.

  default: 20, minimum: 1, maximum: 100

- `organization_id: optional string`

  A child organization to read instead of the organization the key was created in, given as the organization's UUID or its `org_`-prefixed ID. Only a `read:org_audit` or `read:compliance_org_data` key created for all of a parent organization's linked organizations can name a child of that parent. A value in neither form returns a 400; an organization that is not a child of the key's parent, or where the Plugins API is not available, returns a 404. Any other key may pass only its own organization's ID here; another organization returns a 404. A key with no organization of its own must always pass `organization_id`.

- `page: optional string`

  Optionally set to the `next_page` token from the previous response.

  maxLength: 2048

- `target_type: optional "organization" or "rbac_group"`

  Only settings for this kind of target: `organization` (the organization-wide setting) or `rbac_group` (an RBAC Group's).

  - `"organization"`

  - `"rbac_group"`

#### Headers

- `"anthropic-version": optional string`

  The version of the Claude API you want to use.

  Read more about versioning and our version history [here](https://platform.claude.com/docs/en/api/versioning?sdk=http).

- `"anthropic-beta": optional array of AnthropicBeta`

  Optional header to specify the beta version(s) you want to use.

  - `string`

  - `"computer-use-2024-10-22"`

  - `"computer-use-2025-01-24"`

  - `"output-128k-2025-02-19"`

  - `"mcp-client-2025-04-04"`

  - `"mcp-client-2025-11-20"`

  - `"dev-full-thinking-2025-05-14"`

  - `"interleaved-thinking-2025-05-14"`

  - `"code-execution-2025-05-22"`

  - `"context-1m-2025-08-07"`

  - `"context-management-2025-06-27"`

  - `"model-context-window-exceeded-2025-08-26"`

  - `"fast-mode-2026-02-01"`

  - `"output-300k-2026-03-24"`

  - `"user-profiles-2026-03-24"`

  - `"user-profiles-2026-08-18"`

  - `"user-profiles-2026-09-04"`

  - `"advisor-tool-2026-03-01"`

  - `"managed-agents-2026-04-01"`

  - `"dreaming-2026-04-21"`

  - `"thinking-token-count-2026-05-13"`

  - `"server-side-fallback-2026-06-01"`

  - `"server-side-fallback-2026-07-01"`

  - `"fallback-credit-2026-06-01"`

  - `"fallback-credit-2026-07-01"`

  - `"agent-memory-2026-07-22"`

  - `"mid-conversation-tool-changes-2026-07-01"`

  - `"compact-2026-01-12"`

  - `"computer-use-2025-11-24"`

  - `"mcp-tunnels-2026-06-22"`

  - `"structured-outputs-2025-11-13"`

  - `"task-budgets-2026-03-13"`

  - `"thinking-display-updates-2026-08-18"`

  - `"mid-conversation-output-config-2026-07-01"`

  - `"thinking-binding-controls-2026-08-01"`

  - `"mid-conversation-system-clear-at-2026-08-21"`

  - `"compact-2026-09-04"`

  - `"inline-tools-2026-09-15"`

  - `"mcp-client-2026-09-15"`

  - `"ce-plugins-2026-09-01"`

  - `"spend-limit-reads-2026-09-26"`

  - `"telemetry-destinations-2026-08-11"`

  - `"webhooks-2026-10-07"`

  - `"admin-user-sign-out-2026-10-08"`

  - `"message-threads-2026-08-12"`

  - `"analytics-usage-cost-2026-08-24"`

  - `"experimental-claude-tag-2026-10-21"`

  - `"admin-ip-allowlist-2026-10-22"`

  - `"ce-claude-code-managed-settings-2026-10-06"`

  - `"ce-connectors-2026-09-16"`

  - `"ce-project-tags-2026-10-09"`

  - `"efs-2026-10-01"`

  - `"google-managed-data-controls-2026-09-01"`

  - `"mcp-client-2026-11-21"`

  - `"platform-efs-attestation-2026-11-05"`

  - `"resumption-2026-10-08"`

  - `"thinking-display-titles-2026-12-01"`

  - `"user-profiles-billing-2026-10-01"`

#### Returns

- `data: array of BetaPluginInstallationSetting`

  - `type: "plugin_installation_setting"`

    Always `plugin_installation_setting`.

    default: plugin_installation_setting

  - `created_at: string`

    When the target was first given a setting for this Plugin.

    format: date-time

  - `installation_preference: BetaPluginInstallationPreference`

    The setting the target holds for this Plugin. One of `required`, `auto_install`, `available`, `not_available`; a value this API does not yet name is returned as stored.

    - `"auto_install"`

    - `"available"`

    - `"not_available"`

    - `"required"`

  - `plugin_id: string`

    The Plugin's ID.

  - `target: BetaPluginInstallationTarget`

    Whose setting this is: `organization` (the Plugin's own organization-wide setting) or `rbac_group` (one RBAC Group's own setting).

    - `BetaPluginTargetOrganization object`

      - `type: "organization"`

        Every member of the organization.

        default: organization

    - `BetaPluginTargetRBACGroup object`

      - `type: "rbac_group"`

        An RBAC Group.

        default: rbac_group

      - `rbac_group_id: string`

        The RBAC Group's ID.

  - `updated_at: string`

    When the target's setting last changed.

    format: date-time

- `next_page: string or null`

  Token to pass as `page` in the next request to retrieve the next page of data.

#### Example

```bash
curl "https://api.anthropic.com/v1/organizations/plugins/$PLUGIN_ID/installation_settings" \
    -H 'anthropic-version: 2026-10-21' \
    -H "Authorization: Bearer $ANTHROPIC_API_KEY"
```

##### Response (200)

```json
{
  "data": [
    {
      "created_at": "2026-03-14T09:26:53.589793Z",
      "installation_preference": "auto_install",
      "plugin_id": "plugin_01JyHfbRkZvD1gW7oTqXc3Ne",
      "target": {
        "type": "organization"
      },
      "type": "plugin_installation_setting",
      "updated_at": "2026-03-14T09:26:53.589793Z"
    }
  ],
  "next_page": "page_MjAyNi0wOS0xNlQxNDowNTowOVo"
}
```
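
To read every setting, pass each response's `next_page` back as `page`. A minimal sketch, assuming a null `next_page` marks the last page; `list_installation_settings` is a hypothetical helper, and the `sed` match stands in for a JSON parser.

```bash
# Hypothetical helper: print every page of a Plugin's installation settings.
list_installation_settings() {
  url="https://api.anthropic.com/v1/organizations/plugins/$1/installation_settings"
  page=""

  while :; do
    # Rebuild the query: the maximum page size, plus the token after page one.
    set -- --data-urlencode "limit=100"
    if [ -n "$page" ]; then
      set -- "$@" --data-urlencode "page=$page"
    fi

    # --get sends the encoded pairs as a query string instead of a body.
    body=$(curl --fail --silent --show-error --get "$url" "$@" \
      -H 'anthropic-version: 2026-10-21' \
      -H "Authorization: Bearer $ANTHROPIC_API_KEY") || return 1
    printf '%s\n' "$body"

    # Assumption: a null next_page (no quoted value to match) ends the list.
    page=$(printf '%s\n' "$body" | sed -n 's/.*"next_page": *"\([^"]*\)".*/\1/p')
    [ -n "$page" ] || break
  done
}
```

Call it as `list_installation_settings "$PLUGIN_ID"`. Each page is one `GET` request against the shared rate limit, so a larger `limit` means fewer requests.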

### Set Plugin Installation Setting

**POST** `/v1/organizations/plugins/{plugin_id}/installation_settings/{target}`

Set or change an organization-owned Plugin's installation setting for the whole
organization or for one RBAC Group.

Writing the value that a target already holds as its own setting changes nothing.

A member-owned Plugin has shares instead of installation settings, so this path
returns 404 for one.

Send a Plugin's installation-setting writes one at a time. If several writes for the
same Plugin arrive at the same time, the server handles them one after another and
can answer some of them with `503` instead of applying them. That `503` carries
`x-should-retry: true`, and the write is safe to repeat: wait a second or two, then
send it again.
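
A minimal sketch of that retry. The `set_installation_setting` helper is hypothetical, and the five-attempt cap is an arbitrary choice, not an API limit.

```bash
# Hypothetical helper: write one setting, retrying a retryable 503.
# Usage: set_installation_setting PLUGIN_ID TARGET PREFERENCE
set_installation_setting() {
  url="https://api.anthropic.com/v1/organizations/plugins/$1/installation_settings/$2"
  attempt=1

  while [ "$attempt" -le 5 ]; do   # assumed cap on attempts
    # Capture the response headers, then the status code as the last line.
    reply=$(curl --silent --show-error --output /dev/null \
      --dump-header - --write-out '%{http_code}' "$url" \
      -H 'Content-Type: application/json' \
      -H 'anthropic-version: 2026-10-21' \
      -H "Authorization: Bearer $ANTHROPIC_API_KEY" \
      -d "{\"installation_preference\": \"$3\"}") || return 1
    code=$(printf '%s\n' "$reply" | tail -n 1)

    case $code in
      2??) return 0 ;;
    esac

    # Repeat only when the server marks the 503 as safe to retry.
    if [ "$code" = 503 ] && printf '%s\n' "$reply" | grep -qi '^x-should-retry: *true'; then
      sleep 2
      attempt=$((attempt + 1))
    else
      echo "write failed with HTTP $code" >&2
      return 1
    fi
  done

  echo "write still returning 503 after 5 attempts" >&2
  return 1
}
```

Calling the function once per target in a plain loop, rather than in background jobs, keeps a Plugin's writes one at a time.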

**Accepted credentials:** an Admin API key with the `write:plugins` scope.

**Rate limit:** 60 requests per minute per organization, shared by all Plugins API requests that create, change, or delete something.

The `anthropic-beta: ce-plugins-2026-09-01` header is accepted but not required. A request without it must send `anthropic-version`. The Plugins API is available to Claude Enterprise organizations only. It is not available to Claude Platform (Claude Console) organizations, or to organizations with HIPAA readiness enabled.

#### Path parameters

- `plugin_id: string`

  ID of the Plugin (prefixed `plugin_`).

- `target: string`

  The target whose setting is written: the literal `organization` for the Plugin's organization-wide setting, or an RBAC Group's ID (prefixed `rbac_group_`) for that group's own setting. Writing the `organization` target stops the Plugin from inheriting its marketplace's default, even when the value written equals that default.

#### Headers

- `"anthropic-version": optional string`

  The version of the Claude API you want to use.

  Read more about versioning and our version history [here](https://platform.claude.com/docs/en/api/versioning?sdk=http).

- `"anthropic-beta": optional array of AnthropicBeta`

  Optional header to specify the beta version(s) you want to use.

  - `string`

  - `"computer-use-2024-10-22"`

  - `"computer-use-2025-01-24"`

  - `"output-128k-2025-02-19"`

  - `"mcp-client-2025-04-04"`

  - `"mcp-client-2025-11-20"`

  - `"dev-full-thinking-2025-05-14"`

  - `"interleaved-thinking-2025-05-14"`

  - `"code-execution-2025-05-22"`

  - `"context-1m-2025-08-07"`

  - `"context-management-2025-06-27"`

  - `"model-context-window-exceeded-2025-08-26"`

  - `"fast-mode-2026-02-01"`

  - `"output-300k-2026-03-24"`

  - `"user-profiles-2026-03-24"`

  - `"user-profiles-2026-08-18"`

  - `"user-profiles-2026-09-04"`

  - `"advisor-tool-2026-03-01"`

  - `"managed-agents-2026-04-01"`

  - `"dreaming-2026-04-21"`

  - `"thinking-token-count-2026-05-13"`

  - `"server-side-fallback-2026-06-01"`

  - `"server-side-fallback-2026-07-01"`

  - `"fallback-credit-2026-06-01"`

  - `"fallback-credit-2026-07-01"`

  - `"agent-memory-2026-07-22"`

  - `"mid-conversation-tool-changes-2026-07-01"`

  - `"compact-2026-01-12"`

  - `"computer-use-2025-11-24"`

  - `"mcp-tunnels-2026-06-22"`

  - `"structured-outputs-2025-11-13"`

  - `"task-budgets-2026-03-13"`

  - `"thinking-display-updates-2026-08-18"`

  - `"mid-conversation-output-config-2026-07-01"`

  - `"thinking-binding-controls-2026-08-01"`

  - `"mid-conversation-system-clear-at-2026-08-21"`

  - `"compact-2026-09-04"`

  - `"inline-tools-2026-09-15"`

  - `"mcp-client-2026-09-15"`

  - `"ce-plugins-2026-09-01"`

  - `"spend-limit-reads-2026-09-26"`

  - `"telemetry-destinations-2026-08-11"`

  - `"webhooks-2026-10-07"`

  - `"admin-user-sign-out-2026-10-08"`

  - `"message-threads-2026-08-12"`

  - `"analytics-usage-cost-2026-08-24"`

  - `"experimental-claude-tag-2026-10-21"`

  - `"admin-ip-allowlist-2026-10-22"`

  - `"ce-claude-code-managed-settings-2026-10-06"`

  - `"ce-connectors-2026-09-16"`

  - `"ce-project-tags-2026-10-09"`

  - `"efs-2026-10-01"`

  - `"google-managed-data-controls-2026-09-01"`

  - `"mcp-client-2026-11-21"`

  - `"platform-efs-attestation-2026-11-05"`

  - `"resumption-2026-10-08"`

  - `"thinking-display-titles-2026-12-01"`

  - `"user-profiles-billing-2026-10-01"`

#### Body parameters

- `installation_preference: BetaPluginInstallationPreference`

  The installation setting the target is to hold for this Plugin: one of `required`, `auto_install`, `available`, `not_available`.

  - `"auto_install"`

  - `"available"`

  - `"not_available"`

  - `"required"`

#### Returns

- `BetaPluginInstallationSetting object`

  The installation setting an organization-owned Plugin holds for one
  target. It has no ID of its own: it is addressed by the Plugin's ID and the
  target.

  - `type: "plugin_installation_setting"`

    Always `plugin_installation_setting`.

    default: plugin_installation_setting

  - `created_at: string`

    When the target was first given a setting for this Plugin.

    format: date-time

  - `installation_preference: BetaPluginInstallationPreference`

    The setting the target holds for this Plugin. One of `required`, `auto_install`, `available`, `not_available`; a value this API does not yet name is returned as stored.

    - `"auto_install"`

    - `"available"`

    - `"not_available"`

    - `"required"`

  - `plugin_id: string`

    The Plugin's ID.

  - `target: BetaPluginInstallationTarget`

    Whose setting this is: `organization` (the Plugin's own organization-wide setting) or `rbac_group` (one RBAC Group's own setting).

    - `BetaPluginTargetOrganization object`

      - `type: "organization"`

        Every member of the organization.

        default: organization

    - `BetaPluginTargetRBACGroup object`

      - `type: "rbac_group"`

        An RBAC Group.

        default: rbac_group

      - `rbac_group_id: string`

        The RBAC Group's ID.

  - `updated_at: string`

    When the target's setting last changed.

    format: date-time

#### Errors

Any method can also return the general [HTTP errors](https://platform.claude.com/docs/en/api/errors?sdk=http).

Each code below is the value of `error.details.error_code` in the response body.

- `sandbox_egress_restricted` (HTTP status 403)

  The request came from a Claude sandbox with restricted network access, which is not allowed to make this request. Send it from outside the sandbox, or from a sandbox with unrestricted network access.

#### Example

```bash
curl "https://api.anthropic.com/v1/organizations/plugins/$PLUGIN_ID/installation_settings/$TARGET" \
    -H 'Content-Type: application/json' \
    -H 'anthropic-version: 2026-10-21' \
    -H "Authorization: Bearer $ANTHROPIC_API_KEY" \
    -d '{
          "installation_preference": "required"
        }'
```

##### Response (200)

```json
{
  "created_at": "2026-03-14T09:26:53.589793Z",
  "installation_preference": "auto_install",
  "plugin_id": "plugin_01JyHfbRkZvD1gW7oTqXc3Ne",
  "target": {
    "type": "organization"
  },
  "type": "plugin_installation_setting",
  "updated_at": "2026-03-14T09:26:53.589793Z"
}
```

### Remove Plugin Installation Setting

**DELETE** `/v1/organizations/plugins/{plugin_id}/installation_settings/{target}`

Remove an organization-owned Plugin's own installation setting for the whole
organization or for one RBAC Group.

Removing the `organization` target returns the Plugin to its marketplace's default
installation setting and leaves the groups' settings in place. Removing a group's
setting makes the group's members fall back to the Plugin's organization-wide setting
or to the settings of their other groups.

A target that holds no setting of its own returns 404 (a Plugin that already inherits
its marketplace's default holds no `organization` setting), and so does a member-owned
Plugin.

A removal counts as one of the Plugin's installation-setting writes: send all of those
writes one at a time. If several arrive for the same Plugin at the same time, the server
handles them one after another and can answer some of them with `503` and
`x-should-retry: true` instead of applying them; wait a second or two and send the
removal again. A `404` on the repeat means the setting is already gone.
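
A minimal sketch of a removal that treats a `404` as success only on a repeat. The `remove_installation_setting` helper is hypothetical, and the five-attempt cap is an arbitrary choice, not an API limit.

```bash
# Hypothetical helper: remove one target's own setting.
# Usage: remove_installation_setting PLUGIN_ID TARGET
remove_installation_setting() {
  url="https://api.anthropic.com/v1/organizations/plugins/$1/installation_settings/$2"
  attempt=1

  while [ "$attempt" -le 5 ]; do   # assumed cap on attempts
    # Capture the response headers, then the status code as the last line.
    reply=$(curl --silent --show-error --output /dev/null \
      --dump-header - --write-out '%{http_code}' -X DELETE "$url" \
      -H 'anthropic-version: 2026-10-21' \
      -H "Authorization: Bearer $ANTHROPIC_API_KEY") || return 1
    code=$(printf '%s\n' "$reply" | tail -n 1)

    case $code in
      2??) return 0 ;;
    esac

    # On a repeat, 404 means the setting is already gone.
    if [ "$code" = 404 ] && [ "$attempt" -gt 1 ]; then
      return 0
    fi

    if [ "$code" = 503 ] && printf '%s\n' "$reply" | grep -qi '^x-should-retry: *true'; then
      sleep 2
      attempt=$((attempt + 1))
    else
      echo "removal failed with HTTP $code" >&2
      return 1
    fi
  done

  echo "removal still returning 503 after 5 attempts" >&2
  return 1
}
```

A `404` on the first attempt is reported as a failure here, because it can also mean that the Plugin is member-owned.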

**Accepted credentials:** an Admin API key with the `write:plugins` scope.

**Rate limit:** 60 requests per minute per organization, shared by all Plugins API requests that create, change, or delete something.

The `anthropic-beta: ce-plugins-2026-09-01` header is accepted but not required. A request without it must send `anthropic-version`. The Plugins API is available to Claude Enterprise organizations only. It is not available to Claude Platform (Claude Console) organizations, or to organizations with HIPAA readiness enabled.

#### Path parameters

- `plugin_id: string`

  ID of the Plugin (prefixed `plugin_`).

- `target: string`

  The target whose setting is removed: the literal `organization` for the Plugin's organization-wide setting, or an RBAC Group's ID (prefixed `rbac_group_`) for that group's setting. Removing the `organization` setting returns the Plugin to its marketplace's default.
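
The two path parameters can be checked against these documented forms before a request is sent. A minimal sketch follows; `setting_url` is a hypothetical helper, and it checks only the prefixes, not whether the IDs exist.

```bash
# Hypothetical helper: build the request URL after checking the ID prefixes.
setting_url() {
  local plugin_id="$1" target="$2"

  # Plugin IDs are prefixed with plugin_.
  case "$plugin_id" in
    plugin_?*) ;;
    *) echo "not a Plugin ID: $plugin_id" >&2; return 1 ;;
  esac

  # The target is the literal "organization" or an RBAC Group ID.
  case "$target" in
    organization | rbac_group_?*) ;;
    *) echo "not a valid target: $target" >&2; return 1 ;;
  esac

  printf 'https://api.anthropic.com/v1/organizations/plugins/%s/installation_settings/%s\n' \
    "$plugin_id" "$target"
}
```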

#### Headers

- `"anthropic-version": optional string`

  The version of the Claude API you want to use.

  Read more about [versioning and our version history](https://platform.claude.com/docs/en/api/versioning?sdk=http).

- `"anthropic-beta": optional array of AnthropicBeta`

  Optional header to specify the beta version(s) you want to use.

  - `string`

  - `"computer-use-2024-10-22"`

  - `"computer-use-2025-01-24"`

  - `"output-128k-2025-02-19"`

  - `"mcp-client-2025-04-04"`

  - `"mcp-client-2025-11-20"`

  - `"dev-full-thinking-2025-05-14"`

  - `"interleaved-thinking-2025-05-14"`

  - `"code-execution-2025-05-22"`

  - `"context-1m-2025-08-07"`

  - `"context-management-2025-06-27"`

  - `"model-context-window-exceeded-2025-08-26"`

  - `"fast-mode-2026-02-01"`

  - `"output-300k-2026-03-24"`

  - `"user-profiles-2026-03-24"`

  - `"user-profiles-2026-08-18"`

  - `"user-profiles-2026-09-04"`

  - `"advisor-tool-2026-03-01"`

  - `"managed-agents-2026-04-01"`

  - `"dreaming-2026-04-21"`

  - `"thinking-token-count-2026-05-13"`

  - `"server-side-fallback-2026-06-01"`

  - `"server-side-fallback-2026-07-01"`

  - `"fallback-credit-2026-06-01"`

  - `"fallback-credit-2026-07-01"`

  - `"agent-memory-2026-07-22"`

  - `"mid-conversation-tool-changes-2026-07-01"`

  - `"compact-2026-01-12"`

  - `"computer-use-2025-11-24"`

  - `"mcp-tunnels-2026-06-22"`

  - `"structured-outputs-2025-11-13"`

  - `"task-budgets-2026-03-13"`

  - `"thinking-display-updates-2026-08-18"`

  - `"mid-conversation-output-config-2026-07-01"`

  - `"thinking-binding-controls-2026-08-01"`

  - `"mid-conversation-system-clear-at-2026-08-21"`

  - `"compact-2026-09-04"`

  - `"inline-tools-2026-09-15"`

  - `"mcp-client-2026-09-15"`

  - `"ce-plugins-2026-09-01"`

  - `"spend-limit-reads-2026-09-26"`

  - `"telemetry-destinations-2026-08-11"`

  - `"webhooks-2026-10-07"`

  - `"admin-user-sign-out-2026-10-08"`

  - `"message-threads-2026-08-12"`

  - `"analytics-usage-cost-2026-08-24"`

  - `"experimental-claude-tag-2026-10-21"`

  - `"admin-ip-allowlist-2026-10-22"`

  - `"ce-claude-code-managed-settings-2026-10-06"`

  - `"ce-connectors-2026-09-16"`

  - `"ce-project-tags-2026-10-09"`

  - `"efs-2026-10-01"`

  - `"google-managed-data-controls-2026-09-01"`

  - `"mcp-client-2026-11-21"`

  - `"platform-efs-attestation-2026-11-05"`

  - `"resumption-2026-10-08"`

  - `"thinking-display-titles-2026-12-01"`

  - `"user-profiles-billing-2026-10-01"`

#### Returns

- `BetaDeletedPluginInstallationSetting object`

  Confirmation that one target's installation setting was removed. It identifies the
  setting by its Plugin and target rather than by an ID.

  - `type: "plugin_installation_setting_deleted"`

    Always `plugin_installation_setting_deleted`.

    default: plugin_installation_setting_deleted

  - `plugin_id: string`

    The Plugin's ID.

  - `target: BetaPluginInstallationTarget`

    Whose setting was removed.

    - `BetaPluginTargetOrganization object`

      - `type: "organization"`

        Every member of the organization.

        default: organization

    - `BetaPluginTargetRBACGroup object`

      - `type: "rbac_group"`

        An RBAC Group.

        default: rbac_group

      - `rbac_group_id: string`

        The RBAC Group's ID.

#### Errors

Any method can also return the general [HTTP errors](https://platform.claude.com/docs/en/api/errors?sdk=http).

Each code below is the value of `error.details.error_code` in the response body.

- `sandbox_egress_restricted` (HTTP status 403)

  The request came from a Claude sandbox with restricted network access, which is not allowed to make this request. Send it from outside the sandbox, or from a sandbox with unrestricted network access.
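
A script can branch on this code rather than on the HTTP status alone. The sketch below assumes `error_code` appears at most once in the response body; `error_code_of` and `explain_error` are hypothetical names.

```bash
# Hypothetical helper: print the error_code value from a JSON body on stdin.
# Assumption: the key occurs at most once, so a text match is enough.
error_code_of() {
  sed -n 's/.*"error_code" *: *"\([^"]*\)".*/\1/p'
}

# Hypothetical helper: turn an error body on stdin into a short hint.
explain_error() {
  local code
  code=$(error_code_of)
  case "$code" in
    sandbox_egress_restricted) echo "send the request from outside the restricted sandbox" ;;
    "") echo "no error_code in the response" ;;
    *) echo "unhandled error_code: $code" ;;
  esac
}
```

Where `jq` is available, `jq -r '.error.details.error_code // empty'` reads the exact path and is sturdier than a text match.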

#### Example

```bash
curl "https://api.anthropic.com/v1/organizations/plugins/$PLUGIN_ID/installation_settings/$TARGET" \
    -X DELETE \
    -H 'anthropic-version: 2026-10-21' \
    -H "Authorization: Bearer $ANTHROPIC_API_KEY"
```

##### Response (200)

```json
{
  "plugin_id": "plugin_01JyHfbRkZvD1gW7oTqXc3Ne",
  "target": {
    "type": "organization"
  },
  "type": "plugin_installation_setting_deleted"
}
```

## Plugins › Shares

### List Plugin Shares

**GET** `/v1/organizations/plugins/{plugin_id}/shares`

List the shares that the owner of a member-owned Plugin has given, most recently
granted first. A share goes to every member of the organization, to an RBAC Group, or
to one member.

Shares are read-only in this API: members give and withdraw them in claude.ai. Every
share listed was given by the Plugin's `owner`. An organization-owned Plugin has
installation settings instead of shares, so this path returns 404 for such a Plugin.

**Accepted credentials:** an Admin API key with the `read:plugins` or `read:org_audit` scope, or a Compliance Access Key with the `read:compliance_org_data` scope. The `read:compliance_org_data` scope is accepted only while the Compliance API is enabled.

**Rate limit:** 300 requests per minute for the organization the key was created in (the parent organization, if the key has no organization of its own), shared by all Plugins API `GET` and validation requests.

The `anthropic-beta: ce-plugins-2026-09-01` header is accepted but not required. A request without it must send `anthropic-version`. The Plugins API is available to Claude Enterprise organizations only. It is not available to Claude Platform (Claude Console) organizations, or to organizations with HIPAA readiness enabled.

#### Path parameters

- `plugin_id: string`

  ID of the Plugin (prefixed `plugin_`).

#### Query parameters

- `limit: optional number`

  Number of items to return per page.

  Defaults to `20`. Ranges from `1` to `100`.

  default: 20, minimum: 1, maximum: 100

- `organization_id: optional string`

  The organization to read, given as its UUID or its `org_`-prefixed ID. A `read:org_audit` or `read:compliance_org_data` key created for all of a parent organization's linked organizations can name a child organization of that parent to read instead of the organization the key was created in. A value that is neither a UUID nor an `org_`-prefixed ID returns a 400; an organization that is not a child of the key's parent, or one where the Plugins API is not available, returns a 404. Any other key may pass only its own organization's ID; another organization returns a 404. A key with no organization of its own must always pass `organization_id`.

- `page: optional string`

  Set to the `next_page` token from the previous response to retrieve the next page.

  maxLength: 2048

- `target_type: optional "organization" or "organization_member" or "rbac_group"`

  Return only shares with this kind of target: `organization` (every member), `rbac_group` (one RBAC Group), or `organization_member` (one member).

  - `"organization"`

  - `"organization_member"`

  - `"rbac_group"`
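
These parameters can be combined in one request. A minimal sketch, assuming a parent-level `read:org_audit` key that reads a child organization's RBAC Group shares; `list_group_shares` is a hypothetical name.

```bash
# Hypothetical helper: list one child organization's RBAC Group shares.
list_group_shares() {
  local plugin_id="$1" organization_id="$2"

  # -G sends the --data-urlencode pairs as a URL-encoded query string.
  curl -sS -G "https://api.anthropic.com/v1/organizations/plugins/$plugin_id/shares" \
    --data-urlencode "organization_id=$organization_id" \
    --data-urlencode 'target_type=rbac_group' \
    --data-urlencode 'limit=100' \
    -H 'anthropic-version: 2026-10-21' \
    -H "Authorization: Bearer $ANTHROPIC_API_KEY"
}
```

For example, `list_group_shares "$PLUGIN_ID" "$CHILD_ORG_ID"`, where `CHILD_ORG_ID` is a placeholder for the child organization's UUID or `org_`-prefixed ID.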

#### Headers

- `"anthropic-version": optional string`

  The version of the Claude API you want to use.

  Read more about [versioning and our version history](https://platform.claude.com/docs/en/api/versioning?sdk=http).

- `"anthropic-beta": optional array of AnthropicBeta`

  Optional header to specify the beta version(s) you want to use.

  - `string`

  - `"computer-use-2024-10-22"`

  - `"computer-use-2025-01-24"`

  - `"output-128k-2025-02-19"`

  - `"mcp-client-2025-04-04"`

  - `"mcp-client-2025-11-20"`

  - `"dev-full-thinking-2025-05-14"`

  - `"interleaved-thinking-2025-05-14"`

  - `"code-execution-2025-05-22"`

  - `"context-1m-2025-08-07"`

  - `"context-management-2025-06-27"`

  - `"model-context-window-exceeded-2025-08-26"`

  - `"fast-mode-2026-02-01"`

  - `"output-300k-2026-03-24"`

  - `"user-profiles-2026-03-24"`

  - `"user-profiles-2026-08-18"`

  - `"user-profiles-2026-09-04"`

  - `"advisor-tool-2026-03-01"`

  - `"managed-agents-2026-04-01"`

  - `"dreaming-2026-04-21"`

  - `"thinking-token-count-2026-05-13"`

  - `"server-side-fallback-2026-06-01"`

  - `"server-side-fallback-2026-07-01"`

  - `"fallback-credit-2026-06-01"`

  - `"fallback-credit-2026-07-01"`

  - `"agent-memory-2026-07-22"`

  - `"mid-conversation-tool-changes-2026-07-01"`

  - `"compact-2026-01-12"`

  - `"computer-use-2025-11-24"`

  - `"mcp-tunnels-2026-06-22"`

  - `"structured-outputs-2025-11-13"`

  - `"task-budgets-2026-03-13"`

  - `"thinking-display-updates-2026-08-18"`

  - `"mid-conversation-output-config-2026-07-01"`

  - `"thinking-binding-controls-2026-08-01"`

  - `"mid-conversation-system-clear-at-2026-08-21"`

  - `"compact-2026-09-04"`

  - `"inline-tools-2026-09-15"`

  - `"mcp-client-2026-09-15"`

  - `"ce-plugins-2026-09-01"`

  - `"spend-limit-reads-2026-09-26"`

  - `"telemetry-destinations-2026-08-11"`

  - `"webhooks-2026-10-07"`

  - `"admin-user-sign-out-2026-10-08"`

  - `"message-threads-2026-08-12"`

  - `"analytics-usage-cost-2026-08-24"`

  - `"experimental-claude-tag-2026-10-21"`

  - `"admin-ip-allowlist-2026-10-22"`

  - `"ce-claude-code-managed-settings-2026-10-06"`

  - `"ce-connectors-2026-09-16"`

  - `"ce-project-tags-2026-10-09"`

  - `"efs-2026-10-01"`

  - `"google-managed-data-controls-2026-09-01"`

  - `"mcp-client-2026-11-21"`

  - `"platform-efs-attestation-2026-11-05"`

  - `"resumption-2026-10-08"`

  - `"thinking-display-titles-2026-12-01"`

  - `"user-profiles-billing-2026-10-01"`

#### Returns

- `data: array of BetaPluginShare`

  - `type: "plugin_share"`

    Always `plugin_share`.

    default: plugin_share

  - `granted_at: string`

    When the share was given. If the share's role is later changed in claude.ai, the share is re-granted and this field carries the time of that change.

    format: date-time

  - `plugin_id: string`

    The Plugin's ID.

  - `target: BetaPluginShareTarget`

    The target the Plugin is shared with: `organization` (every member), `rbac_group` (one RBAC Group), or `organization_member` (one member).

    - `BetaPluginTargetOrganization object`

      - `type: "organization"`

        Every member of the organization.

        default: organization

    - `BetaPluginTargetRBACGroup object`

      - `type: "rbac_group"`

        An RBAC Group.

        default: rbac_group

      - `rbac_group_id: string`

        The RBAC Group's ID.

    - `BetaPluginTargetOrganizationMember object`

      - `type: "organization_member"`

        One member of the organization.

        default: organization_member

      - `user_id: string`

        The member's User ID.

- `next_page: string or null`

  Token to pass as `page` in the next request to retrieve the next page of data.
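
To collect every share, feed each `next_page` token back in as `page`. A minimal sketch, assuming a `null` `next_page` marks the last page and that tokens contain no double quotes; `list_all_shares` is a hypothetical name.

```bash
# Hypothetical helper: print every page of a Plugin's shares, one body per request.
list_all_shares() {
  local plugin_id="$1" page="" body

  while :; do
    # Reuse the positional parameters to add page only after the first request.
    if [ -n "$page" ]; then
      set -- --data-urlencode "page=$page"
    else
      set --
    fi

    # --fail makes curl exit non-zero on HTTP errors.
    body=$(curl -sS --fail -G \
      "https://api.anthropic.com/v1/organizations/plugins/$plugin_id/shares" \
      --data-urlencode 'limit=100' "$@" \
      -H 'anthropic-version: 2026-10-21' \
      -H "Authorization: Bearer $ANTHROPIC_API_KEY") || return 1
    printf '%s\n' "$body"

    # Assumption: null marks the last page; it does not match, so page is empty.
    page=$(printf '%s\n' "$body" | sed -n 's/.*"next_page" *: *"\([^"]*\)".*/\1/p')
    [ -n "$page" ] || return 0
  done
}
```

Requesting the maximum `limit` of `100` keeps the number of calls, and so the use of the shared rate limit, as low as possible.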

#### Example

```bash
curl "https://api.anthropic.com/v1/organizations/plugins/$PLUGIN_ID/shares" \
    -H 'anthropic-version: 2026-10-21' \
    -H "Authorization: Bearer $ANTHROPIC_API_KEY"
```

##### Response (200)

```json
{
  "data": [
    {
      "granted_at": "2026-03-14T09:26:53.589793Z",
      "plugin_id": "plugin_01JyHfbRkZvD1gW7oTqXc3Ne",
      "target": {
        "type": "organization"
      },
      "type": "plugin_share"
    }
  ],
  "next_page": "page_MjAyNi0wOS0xNlQxNDowNTowOVo"
}
```