---
title: Plugins
url: https://platform.claude.com/docs/en/api/beta/organization/claude_tag/bundles/plugins
---

# Plugins

## Get Bundle Plugins

**GET** `/v1/organizations/claude_tag/bundles/{bundle_id}/plugins`

Get the identifiers of the Plugins a Bundle holds.

### Path parameters

- `bundle_id: string`

  The Bundle's identifier, starting with `capp_`.

### Headers

- `"anthropic-version": optional string`

  The version of the Claude API you want to use.

  Read more about [versioning and our version history](https://platform.claude.com/docs/en/api/versioning?sdk=http).

- `"anthropic-beta": optional array of AnthropicBeta`

  This endpoint is in beta: requests must send `experimental-claude-tag-2026-10-21` in this header.

  - `string`

  - `"computer-use-2024-10-22"`

  - `"computer-use-2025-01-24"`

  - `"output-128k-2025-02-19"`

  - `"mcp-client-2025-04-04"`

  - `"mcp-client-2025-11-20"`

  - `"dev-full-thinking-2025-05-14"`

  - `"interleaved-thinking-2025-05-14"`

  - `"code-execution-2025-05-22"`

  - `"context-1m-2025-08-07"`

  - `"context-management-2025-06-27"`

  - `"model-context-window-exceeded-2025-08-26"`

  - `"fast-mode-2026-02-01"`

  - `"output-300k-2026-03-24"`

  - `"user-profiles-2026-03-24"`

  - `"user-profiles-2026-08-18"`

  - `"user-profiles-2026-09-04"`

  - `"advisor-tool-2026-03-01"`

  - `"managed-agents-2026-04-01"`

  - `"dreaming-2026-04-21"`

  - `"thinking-token-count-2026-05-13"`

  - `"server-side-fallback-2026-06-01"`

  - `"server-side-fallback-2026-07-01"`

  - `"fallback-credit-2026-06-01"`

  - `"fallback-credit-2026-07-01"`

  - `"agent-memory-2026-07-22"`

  - `"mid-conversation-tool-changes-2026-07-01"`

  - `"compact-2026-01-12"`

  - `"computer-use-2025-11-24"`

  - `"mcp-tunnels-2026-06-22"`

  - `"structured-outputs-2025-11-13"`

  - `"task-budgets-2026-03-13"`

  - `"thinking-display-updates-2026-08-18"`

  - `"mid-conversation-output-config-2026-07-01"`

  - `"thinking-binding-controls-2026-08-01"`

  - `"mid-conversation-system-clear-at-2026-08-21"`

  - `"compact-2026-09-04"`

  - `"inline-tools-2026-09-15"`

  - `"mcp-client-2026-09-15"`

  - `"ce-plugins-2026-09-01"`

  - `"spend-limit-reads-2026-09-26"`

  - `"telemetry-destinations-2026-08-11"`

  - `"webhooks-2026-10-07"`

  - `"admin-user-sign-out-2026-10-08"`

  - `"message-threads-2026-08-12"`

  - `"analytics-usage-cost-2026-08-24"`

  - `"experimental-claude-tag-2026-10-21"`

  - `"admin-ip-allowlist-2026-10-22"`

  - `"ce-claude-code-managed-settings-2026-10-06"`

  - `"ce-connectors-2026-09-16"`

  - `"ce-project-tags-2026-10-09"`

  - `"efs-2026-10-01"`

  - `"google-managed-data-controls-2026-09-01"`

  - `"mcp-client-2026-11-21"`

  - `"platform-efs-attestation-2026-11-05"`

  - `"resumption-2026-10-08"`

  - `"thinking-display-titles-2026-12-01"`

  - `"user-profiles-billing-2026-10-01"`

### Returns

- `BetaClaudeTagBundlePlugins object`

  The Plugins a Bundle holds. These Plugins load in the sessions that can use the Bundle.

  - `type: "bundle_plugins"`

  - `bundle_id: string`

    The Bundle's identifier. Starts with `capp_`.

  - `plugin_ids: array of string`

    The Plugins' identifiers, in the order the Bundle holds them. Each starts with `plugin_`, except that an entry added in claude.ai can have another form. Empty when the Bundle holds no Plugins.
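
Because an entry added in claude.ai may not start with `plugin_`, a client should not rely on the prefix. The sketch below shows one way to tell the two forms apart without dropping either. The function name `label_plugin_ids` and the labels `plugin` and `other` are hypothetical.

```bash
# Hypothetical helper: reads one identifier per line on stdin and prints
# "<label><TAB><identifier>", keeping the input order.
label_plugin_ids() {
  local id
  while IFS= read -r id; do
    case "$id" in
      plugin_*) printf 'plugin\t%s\n' "$id" ;; # the usual form
      *) printf 'other\t%s\n' "$id" ;;         # another form, for example one added in claude.ai
    esac
  done
}
```

Assuming `jq` is installed and the response was saved to a hypothetical `response.json`, you could run `jq -r '.plugin_ids[]' response.json | label_plugin_ids`. An empty list produces no output.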

### Errors

Any method can also return the general [HTTP errors](https://platform.claude.com/docs/en/api/errors?sdk=http).

Each code below is the value of `error.details.error_code` in the response body.

- `api_key_scope_missing` (HTTP status 403)

  The API key lacks the scope the request needs: `read:claude_tag` for a read, `write:claude_tag` for a change.

- `claude_tag_writes_not_enabled` (HTTP status 403)

  Changes through the Claude Tag API are not enabled for the organization.

- `compliance_configuration_restricted` (HTTP status 403)

  The organization's compliance configuration does not let Claude Tag store anything new.

- `organization_level_scoped_api_key_required` (HTTP status 403)

  The credential is not a scoped API key that is bound at the organization level.
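
All of these codes share HTTP status 403, so the status alone does not say what went wrong. A minimal sketch of reading `error.details.error_code` from a failed request follows. It assumes `curl` and `jq` are installed and `ANTHROPIC_API_KEY` is set; the function name `get_bundle_plugins` and the `unknown` fallback are hypothetical.

```bash
# Hypothetical helper: get_bundle_plugins BUNDLE_ID
# Assumes curl, jq, and ANTHROPIC_API_KEY are available.
get_bundle_plugins() {
  local response status body code

  # -w appends the HTTP status on its own line after the body.
  response=$(curl -sS -w '\n%{http_code}' \
      "https://api.anthropic.com/v1/organizations/claude_tag/bundles/$1/plugins" \
      -H 'anthropic-version: 2026-10-21' \
      -H 'anthropic-beta: experimental-claude-tag-2026-10-21' \
      -H "Authorization: Bearer $ANTHROPIC_API_KEY") || return 1

  status=$(printf '%s\n' "$response" | tail -n 1) # last line: the status
  body=$(printf '%s\n' "$response" | sed '$d')    # everything before it: the body

  if [ "$status" = 200 ]; then
    printf '%s\n' "$body"
    return 0
  fi

  # Fall back to "unknown" when the field is absent or the body is not JSON.
  code=$(printf '%s' "$body" | jq -r '.error.details.error_code // "unknown"' 2>/dev/null) || code=unknown
  echo "HTTP $status: $code" >&2
  return 1
}
```

The fallback covers general HTTP errors, which may not carry an `error_code`.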

### Example

```bash
# Requires BUNDLE_ID (starts with capp_) and ANTHROPIC_API_KEY to be set.
curl "https://api.anthropic.com/v1/organizations/claude_tag/bundles/$BUNDLE_ID/plugins" \
    -H 'anthropic-version: 2026-10-21' \
    -H 'anthropic-beta: experimental-claude-tag-2026-10-21' \
    -H "Authorization: Bearer $ANTHROPIC_API_KEY"
```

#### Response (200)

```json
{
  "bundle_id": "capp_011CZkZjLP1cWxj5EtMmdgbq",
  "plugin_ids": [
    "plugin_01JyHfbRkZvD1gW7oTqXc3Ne"
  ],
  "type": "bundle_plugins"
}
```

## Update Bundle Plugins

**POST** `/v1/organizations/claude_tag/bundles/{bundle_id}/plugins`

Replace the Plugins a Bundle holds. Sending `plugin_ids` replaces the whole list, sending `null` or an empty list clears it, and omitting `plugin_ids` changes nothing.

Each Plugin the update adds must be available to the organization; a Plugin the Bundle already holds can always be kept. If two updates target the same Bundle, the later one wins. Some Bundles are managed in claude.ai, and updating one of them returns HTTP status 400.
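
Since the update replaces the whole list, adding a single Plugin means reading the current list, appending to it, and sending the result back. One possible sketch of that read-modify-write sequence follows, assuming `curl` and `jq` are installed and `ANTHROPIC_API_KEY` is set. The function name `add_plugin` is hypothetical.

```bash
# Hypothetical helper: add_plugin BUNDLE_ID PLUGIN_ID
# Assumes curl, jq, and ANTHROPIC_API_KEY are available.
add_plugin() {
  local url current body
  url="https://api.anthropic.com/v1/organizations/claude_tag/bundles/$1/plugins"

  # Read the current list; -f makes an HTTP error stop the function before any write.
  current=$(curl -fsS "$url" \
      -H 'anthropic-version: 2026-10-21' \
      -H 'anthropic-beta: experimental-claude-tag-2026-10-21' \
      -H "Authorization: Bearer $ANTHROPIC_API_KEY") || return 1

  # Keep every existing entry as it is and append the new one only if it is absent.
  body=$(printf '%s' "$current" | jq -c --arg id "$2" \
      '{plugin_ids: (if any(.plugin_ids[]; . == $id) then .plugin_ids else .plugin_ids + [$id] end)}') || return 1

  # Send the full list back; without -f, an error body is printed rather than hidden.
  curl -sS "$url" \
      -H 'Content-Type: application/json' \
      -H 'anthropic-version: 2026-10-21' \
      -H 'anthropic-beta: experimental-claude-tag-2026-10-21' \
      -H "Authorization: Bearer $ANTHROPIC_API_KEY" \
      -d "$body"
}
```

The sequence is not atomic: a change someone else makes between the read and the write is overwritten by this update.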

### Path parameters

- `bundle_id: string`

  The Bundle's identifier, starting with `capp_`.

### Headers

- `"anthropic-version": optional string`

  The version of the Claude API you want to use.

  Read more about [versioning and our version history](https://platform.claude.com/docs/en/api/versioning?sdk=http).

- `"anthropic-beta": optional array of AnthropicBeta`

  This endpoint is in beta: requests must send `experimental-claude-tag-2026-10-21` in this header.

  - `string`

  - `"computer-use-2024-10-22"`

  - `"computer-use-2025-01-24"`

  - `"output-128k-2025-02-19"`

  - `"mcp-client-2025-04-04"`

  - `"mcp-client-2025-11-20"`

  - `"dev-full-thinking-2025-05-14"`

  - `"interleaved-thinking-2025-05-14"`

  - `"code-execution-2025-05-22"`

  - `"context-1m-2025-08-07"`

  - `"context-management-2025-06-27"`

  - `"model-context-window-exceeded-2025-08-26"`

  - `"fast-mode-2026-02-01"`

  - `"output-300k-2026-03-24"`

  - `"user-profiles-2026-03-24"`

  - `"user-profiles-2026-08-18"`

  - `"user-profiles-2026-09-04"`

  - `"advisor-tool-2026-03-01"`

  - `"managed-agents-2026-04-01"`

  - `"dreaming-2026-04-21"`

  - `"thinking-token-count-2026-05-13"`

  - `"server-side-fallback-2026-06-01"`

  - `"server-side-fallback-2026-07-01"`

  - `"fallback-credit-2026-06-01"`

  - `"fallback-credit-2026-07-01"`

  - `"agent-memory-2026-07-22"`

  - `"mid-conversation-tool-changes-2026-07-01"`

  - `"compact-2026-01-12"`

  - `"computer-use-2025-11-24"`

  - `"mcp-tunnels-2026-06-22"`

  - `"structured-outputs-2025-11-13"`

  - `"task-budgets-2026-03-13"`

  - `"thinking-display-updates-2026-08-18"`

  - `"mid-conversation-output-config-2026-07-01"`

  - `"thinking-binding-controls-2026-08-01"`

  - `"mid-conversation-system-clear-at-2026-08-21"`

  - `"compact-2026-09-04"`

  - `"inline-tools-2026-09-15"`

  - `"mcp-client-2026-09-15"`

  - `"ce-plugins-2026-09-01"`

  - `"spend-limit-reads-2026-09-26"`

  - `"telemetry-destinations-2026-08-11"`

  - `"webhooks-2026-10-07"`

  - `"admin-user-sign-out-2026-10-08"`

  - `"message-threads-2026-08-12"`

  - `"analytics-usage-cost-2026-08-24"`

  - `"experimental-claude-tag-2026-10-21"`

  - `"admin-ip-allowlist-2026-10-22"`

  - `"ce-claude-code-managed-settings-2026-10-06"`

  - `"ce-connectors-2026-09-16"`

  - `"ce-project-tags-2026-10-09"`

  - `"efs-2026-10-01"`

  - `"google-managed-data-controls-2026-09-01"`

  - `"mcp-client-2026-11-21"`

  - `"platform-efs-attestation-2026-11-05"`

  - `"resumption-2026-10-08"`

  - `"thinking-display-titles-2026-12-01"`

  - `"user-profiles-billing-2026-10-01"`

### Body parameters

- `plugin_ids: optional array of string or null`

  The full list of Plugins the Bundle should hold; it replaces the current list. Each entry the update adds must be an identifier starting with `plugin_`; entries the Bundle already holds can be sent back unchanged. When the update adds an entry, the list can hold at most 200 distinct entries. `null` or an empty list clears the Bundle's Plugins.
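
The prefix rule and the 200-entry limit can be checked locally before sending a request. The sketch below assumes the current and proposed lists are stored in two files, one identifier per line; the function name `check_plugin_ids` and that file layout are hypothetical.

```bash
# Hypothetical helper: check_plugin_ids CURRENT_FILE PROPOSED_FILE
# Assumes each file holds one identifier per line.
check_plugin_ids() {
  local added distinct

  # Entries in the proposed list that are not in the current list (exact line match).
  added=$(grep -Fxv -f "$1" "$2" || true)

  # Both rules apply only when the update adds an entry.
  [ -n "$added" ] || return 0

  if printf '%s\n' "$added" | grep -qv '^plugin_'; then
    echo 'each added entry must start with plugin_' >&2
    return 1
  fi

  # The limit counts distinct entries, so duplicates are collapsed first.
  distinct=$(LC_ALL=C sort -u "$2" | wc -l)
  if [ "$distinct" -gt 200 ]; then
    echo 'more than 200 distinct entries' >&2
    return 1
  fi
}
```

This check cannot tell whether an added Plugin is available to the organization; the API reports that case as `plugin_not_available`.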

### Returns

- `BetaClaudeTagBundlePlugins object`

  The Plugins a Bundle holds. These Plugins load in the sessions that can use the Bundle.

  - `type: "bundle_plugins"`

  - `bundle_id: string`

    The Bundle's identifier. Starts with `capp_`.

  - `plugin_ids: array of string`

    The Plugins' identifiers, in the order the Bundle holds them. Each starts with `plugin_`, except that an entry added in claude.ai can have another form. Empty when the Bundle holds no Plugins.

### Errors

Any method can also return the general [HTTP errors](https://platform.claude.com/docs/en/api/errors?sdk=http).

Each code below is the value of `error.details.error_code` in the response body.

- `bundle_attachment_not_supported` (HTTP status 400)

  The Bundle has an attachment this API does not support editing, so the Bundle can be changed only in claude.ai.

- `bundle_on_call` (HTTP status 400)

  The Bundle is managed in claude.ai and cannot be changed through the API.

- `cmek_not_ruled_out` (HTTP status 400)

  The request is not supported for an organization that may use customer-managed encryption keys.

- `cmek_operation_unsupported` (HTTP status 400)

  The request is not supported for an organization that uses customer-managed encryption keys.

- `plugin_limit_exceeded` (HTTP status 400)

  The update adds an entry, and the list would hold more than the limit of 200 distinct entries.

- `plugin_not_available` (HTTP status 400)

  The update adds a Plugin that is not available to the organization.

- `api_key_scope_missing` (HTTP status 403)

  The API key lacks the scope the request needs: `read:claude_tag` for a read, `write:claude_tag` for a change.

- `claude_tag_writes_not_enabled` (HTTP status 403)

  Changes through the Claude Tag API are not enabled for the organization.

- `compliance_configuration_restricted` (HTTP status 403)

  The organization's compliance configuration does not let Claude Tag store anything new.

- `organization_level_scoped_api_key_required` (HTTP status 403)

  The credential is not a scoped API key that is bound at the organization level.

- `remote_sessions_not_enabled` (HTTP status 403)

  Remote sessions are not enabled for the organization.

- `slack_channel_set_up_settings_conflict` (HTTP status 409)

  The request set up the channel, and something else then changed or removed it. No part of `settings` was stored.
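
A client might group these codes by what has to change before the update can succeed. The grouping, the labels, and the function name `next_step` in this sketch are assumptions made for illustration, not part of the API.

```bash
# Hypothetical helper: next_step ERROR_CODE
# The groups and labels are illustrative assumptions based on the descriptions above.
next_step() {
  case "$1" in
    bundle_attachment_not_supported | bundle_on_call)
      echo 'edit-in-claude-ai' ;;   # the API cannot change this Bundle
    plugin_limit_exceeded | plugin_not_available)
      echo 'fix-request' ;;         # change plugin_ids and send again
    api_key_scope_missing | organization_level_scoped_api_key_required)
      echo 'fix-credential' ;;      # use a different API key
    cmek_not_ruled_out | cmek_operation_unsupported | claude_tag_writes_not_enabled | \
    compliance_configuration_restricted | remote_sessions_not_enabled)
      echo 'check-organization' ;;  # depends on the organization's configuration
    slack_channel_set_up_settings_conflict)
      echo 'reread-state' ;;        # something else changed; check the current state
    *)
      echo 'unknown' ;;             # general HTTP errors or an unlisted code
  esac
}
```

Assuming `jq` is installed and the error body was saved to a hypothetical `response.json`, you could run `next_step "$(jq -r '.error.details.error_code' response.json)"`.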

### Example

```bash
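# Requires BUNDLE_ID (starts with capp_) and ANTHROPIC_API_KEY to be set.
# Sending a body with -d makes curl use POST.
curl "https://api.anthropic.com/v1/organizations/claude_tag/bundles/$BUNDLE_ID/plugins" \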
    -H 'Content-Type: application/json' \
    -H 'anthropic-version: 2026-10-21' \
    -H 'anthropic-beta: experimental-claude-tag-2026-10-21' \
    -H "Authorization: Bearer $ANTHROPIC_API_KEY" \
    -d '{
          "plugin_ids": [
            "plugin_01JyHfbRkZvD1gW7oTqXc3Ne"
          ]
        }'
```

#### Response (200)

```json
{
  "bundle_id": "capp_011CZkZjLP1cWxj5EtMmdgbq",
  "plugin_ids": [
    "plugin_01JyHfbRkZvD1gW7oTqXc3Ne"
  ],
  "type": "bundle_plugins"
}
```
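
The same request can also clear the list; only the body changes. A minimal sketch follows, assuming `curl` is installed and `ANTHROPIC_API_KEY` is set. The function names `post_plugins` and `clear_plugins` are hypothetical.

```bash
# Hypothetical helper: post_plugins BUNDLE_ID JSON_BODY
# Assumes curl and ANTHROPIC_API_KEY are available.
post_plugins() {
  curl -sS "https://api.anthropic.com/v1/organizations/claude_tag/bundles/$1/plugins" \
      -H 'Content-Type: application/json' \
      -H 'anthropic-version: 2026-10-21' \
      -H 'anthropic-beta: experimental-claude-tag-2026-10-21' \
      -H "Authorization: Bearer $ANTHROPIC_API_KEY" \
      -d "$2"
}

# Hypothetical helper: clear_plugins BUNDLE_ID
# An empty list clears the Bundle's Plugins; '{"plugin_ids": null}' does the same.
clear_plugins() {
  post_plugins "$1" '{"plugin_ids": []}'
}
```

The difference between `null` and an omitted field matters here: a serializer that writes unset fields as `null` would clear the list, while a body without `plugin_ids`, such as `{}`, would leave it unchanged.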

## Domain types

### Beta Claude Tag Bundle Plugins

- `BetaClaudeTagBundlePlugins object`

  The Plugins a Bundle holds. These Plugins load in the sessions that can use the Bundle.

  - `type: "bundle_plugins"`

  - `bundle_id: string`

    The Bundle's identifier. Starts with `capp_`.

  - `plugin_ids: array of string`

    The Plugins' identifiers, in the order the Bundle holds them. Each starts with `plugin_`, except that an entry added in claude.ai can have another form. Empty when the Bundle holds no Plugins.