---
title: Poll for Work
url: https://platform.claude.com/docs/en/api/beta/environments/work/poll
---

# Poll for Work

**GET** `/v1/environments/{environment_id}/work/poll`

Note: the pre-built environment worker provided in the SDKs and CLI calls these endpoints automatically to orchestrate sessions with self-hosted sandbox environments. They are documented here for reference; you do not need to invoke them directly.

Long poll for work items in the environment's queue.

## Path parameters

- `environment_id: string`

  Identifier of the environment to poll (e.g., `env_...`).

## Query parameters

- `block_ms: optional number`

  How long to wait, in milliseconds, for work to arrive before returning. Must be between 1 and 999. If omitted, the request is non-blocking and returns immediately when no work is available.

  minimum: 1

- `reclaim_older_than_ms: optional number`

  Reclaim unacknowledged work items older than this many milliseconds. Defaults to 5000 ms if omitted.

  minimum: 1
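
A minimal sketch of how the two query parameters combine into a request URL, checking the documented bounds on the client side first. The helper name `poll_url` and the identifier `env_example` are hypothetical; the base URL `https://api.anthropic.com` is the one used in this page's curl example.

```bash
# Hypothetical helper: print the poll URL after validating the query parameters.
# Usage: poll_url ENVIRONMENT_ID BLOCK_MS [RECLAIM_OLDER_THAN_MS]
poll_url() {
  local env_id="$1" block_ms="$2" reclaim_ms="${3:-}"
  local url="https://api.anthropic.com/v1/environments/$env_id/work/poll"

  # block_ms must be an integer from 1 to 999.
  case "$block_ms" in
    '' | *[!0-9]*) echo "block_ms must be an integer" >&2; return 1 ;;
  esac
  if [ "$block_ms" -lt 1 ] || [ "$block_ms" -gt 999 ]; then
    echo "block_ms must be between 1 and 999" >&2
    return 1
  fi
  url="$url?block_ms=$block_ms"

  # Leave reclaim_older_than_ms off when unset so the server default applies.
  if [ -n "$reclaim_ms" ]; then
    case "$reclaim_ms" in
      *[!0-9]*) echo "reclaim_older_than_ms must be an integer" >&2; return 1 ;;
    esac
    if [ "$reclaim_ms" -lt 1 ]; then
      echo "reclaim_older_than_ms must be at least 1" >&2
      return 1
    fi
    url="$url&reclaim_older_than_ms=$reclaim_ms"
  fi

  printf '%s\n' "$url"
}

# env_example is a hypothetical environment ID.
poll_url env_example 900 10000
# https://api.anthropic.com/v1/environments/env_example/work/poll?block_ms=900&reclaim_older_than_ms=10000
```

Quote the result when passing it to curl, as in `curl "$(poll_url "$ENVIRONMENT_ID" 900)"`, so the shell does not treat the `?` as a filename pattern.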

## Headers

- `"anthropic-version": optional string`

  The version of the Claude API you want to use.

  Read more about [versioning and our version history](https://platform.claude.com/docs/en/api/versioning?sdk=http).

- `"anthropic-beta": optional array of AnthropicBeta`

  Optional header to specify the beta version(s) you want to use.

  - `string`

  - `"computer-use-2024-10-22"`

  - `"computer-use-2025-01-24"`

  - `"output-128k-2025-02-19"`

  - `"mcp-client-2025-04-04"`

  - `"mcp-client-2025-11-20"`

  - `"dev-full-thinking-2025-05-14"`

  - `"interleaved-thinking-2025-05-14"`

  - `"code-execution-2025-05-22"`

  - `"context-1m-2025-08-07"`

  - `"context-management-2025-06-27"`

  - `"model-context-window-exceeded-2025-08-26"`

  - `"fast-mode-2026-02-01"`

  - `"output-300k-2026-03-24"`

  - `"user-profiles-2026-03-24"`

  - `"user-profiles-2026-08-18"`

  - `"user-profiles-2026-09-04"`

  - `"advisor-tool-2026-03-01"`

  - `"managed-agents-2026-04-01"`

  - `"dreaming-2026-04-21"`

  - `"thinking-token-count-2026-05-13"`

  - `"server-side-fallback-2026-06-01"`

  - `"server-side-fallback-2026-07-01"`

  - `"fallback-credit-2026-06-01"`

  - `"fallback-credit-2026-07-01"`

  - `"agent-memory-2026-07-22"`

  - `"mid-conversation-tool-changes-2026-07-01"`

  - `"compact-2026-01-12"`

  - `"computer-use-2025-11-24"`

  - `"mcp-tunnels-2026-06-22"`

  - `"structured-outputs-2025-11-13"`

  - `"task-budgets-2026-03-13"`

  - `"thinking-display-updates-2026-08-18"`

  - `"mid-conversation-output-config-2026-07-01"`

  - `"thinking-binding-controls-2026-08-01"`

  - `"mid-conversation-system-clear-at-2026-08-21"`

  - `"compact-2026-09-04"`

  - `"inline-tools-2026-09-15"`

  - `"mcp-client-2026-09-15"`

  - `"ce-plugins-2026-09-01"`

  - `"spend-limit-reads-2026-09-26"`

  - `"telemetry-destinations-2026-08-11"`

  - `"webhooks-2026-10-07"`

  - `"admin-user-sign-out-2026-10-08"`

  - `"message-threads-2026-08-12"`

  - `"analytics-usage-cost-2026-08-24"`

  - `"experimental-claude-tag-2026-10-21"`

  - `"admin-ip-allowlist-2026-10-22"`

  - `"ce-claude-code-managed-settings-2026-10-06"`

  - `"ce-connectors-2026-09-16"`

  - `"ce-project-tags-2026-10-09"`

  - `"efs-2026-10-01"`

  - `"google-managed-data-controls-2026-09-01"`

  - `"mcp-client-2026-11-21"`

  - `"platform-efs-attestation-2026-11-05"`

  - `"resumption-2026-10-08"`

  - `"thinking-display-titles-2026-12-01"`

  - `"user-profiles-billing-2026-10-01"`

- `"Anthropic-Worker-ID": optional string`

  Unique identifier for the worker that is polling. Used to track aggregated environment-level work metrics in Console.
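
A minimal sketch of a poll request that sends all three headers. The function name `poll_work` is hypothetical, and the `hostname-PID` worker ID format is an assumption: this page only says the value should be unique per worker. The version and beta values are the ones used in this page's curl examples.

```bash
# Assumption: hostname plus process ID is unique enough for one worker process.
# Computed once so every poll from this worker reports the same ID.
WORKER_ID="${WORKER_ID:-$(uname -n)-$$}"

# Hypothetical helper: poll once and print the response body.
# Expects ENVIRONMENT_ID and ANTHROPIC_API_KEY to be set.
poll_work() {
  curl --silent --show-error --fail \
    "https://api.anthropic.com/v1/environments/$ENVIRONMENT_ID/work/poll" \
    -H 'anthropic-version: 2026-10-21' \
    -H 'anthropic-beta: managed-agents-2026-04-01' \
    -H "Anthropic-Worker-ID: $WORKER_ID" \
    -H "Authorization: Bearer $ANTHROPIC_API_KEY"
}
```

`--fail` makes curl exit with a non-zero status on HTTP errors (400 and above), so callers can tell a failed request from a successful one.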

## Returns

- `BetaSelfHostedWork object`

  A unit of work in a self-hosted environment.

  Work items are queued when sessions are created or when long-dormant sessions receive new messages. The environment worker polls for work to execute in a self-hosted sandbox.

  - `type: "work"`

    The type of object (always `work`)

    default: work

  - `id: string`

    Work identifier (e.g., `work_...`)

  - `acknowledged_at: string or null`

    RFC 3339 timestamp when the work item was acknowledged and assigned to a self-hosted sandbox

  - `created_at: string`

    RFC 3339 timestamp when the work item was created

  - `data: BetaSessionWorkData`

    The work to be performed

    - `type: "session"`

      Type of work data

    - `id: string`

      Session identifier (e.g., `session_...`)

  - `environment_id: string`

    Identifier of the environment this work item belongs to (e.g., `env_...`)

  - `latest_heartbeat_at: string or null`

    RFC 3339 timestamp of the most recent heartbeat

  - `metadata: map[string]`

    User-provided metadata key-value pairs associated with this work item

  - `secret: string or null`

    Credential payload used by the environment worker to execute this work item. May be populated when polling for work; null on all other retrieval paths.

  - `started_at: string or null`

    RFC 3339 timestamp when work execution started

  - `state: "queued" or "starting" or "active" or 2 more`

    Current state of the work item

    - `"queued"`

    - `"starting"`

    - `"active"`

    - `"stopping"`

    - `"stopped"`

  - `stop_requested_at: string or null`

    RFC 3339 timestamp when a stop was requested

  - `stopped_at: string or null`

    RFC 3339 timestamp when work execution stopped
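
A minimal sketch of reading these fields from a response, assuming `jq` is installed. The helper names `summarize_work` and `redact_work` and the `unacknowledged` placeholder are hypothetical. Because `secret` may be populated on this endpoint, the second helper drops it before the object is logged.

```bash
# Assumption: jq is available on PATH.

# Hypothetical helper: read a work object on stdin and print its work ID,
# session ID, state, and acknowledgement time as one tab-separated line.
summarize_work() {
  # acknowledged_at may be null, so fall back to a placeholder string.
  jq -r '[.id, .data.id, .state, (.acknowledged_at // "unacknowledged")] | @tsv'
}

# Hypothetical helper: print the work object on one line without its credential payload.
redact_work() {
  jq -c 'del(.secret)'
}
```

For example, with a response saved to a hypothetical `work.json`, `summarize_work < work.json` prints the summary line and `redact_work < work.json` prints a copy without `secret`.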

## Example

```bash
curl "https://api.anthropic.com/v1/environments/$ENVIRONMENT_ID/work/poll" \
    -H 'anthropic-version: 2026-10-21' \
    -H 'anthropic-beta: managed-agents-2026-04-01' \
    -H "Authorization: Bearer $ANTHROPIC_API_KEY"
```

### Response (200)

```json
{
  "id": "id",
  "acknowledged_at": "acknowledged_at",
  "created_at": "created_at",
  "data": {
    "id": "id",
    "type": "session"
  },
  "environment_id": "environment_id",
  "latest_heartbeat_at": "latest_heartbeat_at",
  "metadata": {
    "foo": "string"
  },
  "secret": "secret",
  "started_at": "started_at",
  "state": "queued",
  "stop_requested_at": "stop_requested_at",
  "stopped_at": "stopped_at",
  "type": "work"
}
```
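
A single request waits at most 999 ms, so waiting longer means repeating the poll. A minimal sketch of such a loop, with a hypothetical function name `wait_for_work`. This page does not specify the response when no work is available; the sketch checks for the `type` field of a work item, which is always `work`.

```bash
# Hypothetical helper: poll up to MAX_ATTEMPTS times and print the first work item.
# Returns 0 if work was found, 1 if attempts ran out, 2 if a request failed.
# Expects ENVIRONMENT_ID and ANTHROPIC_API_KEY to be set.
wait_for_work() {
  local max_attempts="$1" attempt=0 body

  while [ "$attempt" -lt "$max_attempts" ]; do
    attempt=$((attempt + 1))

    # Block on the server for the maximum allowed time (999 ms).
    body=$(curl --silent --show-error --fail \
      "https://api.anthropic.com/v1/environments/$ENVIRONMENT_ID/work/poll?block_ms=999" \
      -H 'anthropic-version: 2026-10-21' \
      -H 'anthropic-beta: managed-agents-2026-04-01' \
      -H "Authorization: Bearer $ANTHROPIC_API_KEY") || return 2

    # A work item always has type "work"; poll again on anything else.
    case "$body" in
      *'"type":"work"'* | *'"type": "work"'*) ;;
      *) continue ;;
    esac

    printf '%s\n' "$body"
    return 0
  done

  return 1
}
```

For example, `work=$(wait_for_work 60)` polls up to 60 times. The loop has no `sleep` because `block_ms` already makes the server wait when the queue is empty.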

## Example (Claude Platform on AWS)

```bash
# --aws-sigv4 requires curl 7.75.0 or later.
curl "https://aws-external-anthropic.$AWS_REGION.api.aws/v1/environments/$ENVIRONMENT_ID/work/poll" \
    -H 'anthropic-version: 2026-10-21' \
    -H 'anthropic-beta: managed-agents-2026-04-01' \
    --aws-sigv4 "aws:amz:$AWS_REGION:aws-external-anthropic" \
    --user "$AWS_ACCESS_KEY_ID:$AWS_SECRET_ACCESS_KEY" \
    -H "x-amz-security-token: $AWS_SESSION_TOKEN" \
    -H "anthropic-workspace-id: $ANTHROPIC_AWS_WORKSPACE_ID"
```

## Example (Google Cloud, Anthropic managed)

```bash
curl "https://claude.googleapis.com/v1/projects/$ANTHROPIC_GOOGLE_CLOUD_PROJECT/locations/global/workspaces/$ANTHROPIC_GOOGLE_CLOUD_WORKSPACE_ID/invoke/v1/environments/$ENVIRONMENT_ID/work/poll" \
    -H 'anthropic-version: 2026-10-21' \
    -H 'anthropic-beta: managed-agents-2026-04-01' \
    -H "Authorization: Bearer $(gcloud auth application-default print-access-token)"
```