---
title: Project Tag Keys
url: https://platform.claude.com/docs/en/api/beta/organization/apps/project_tag_keys
---

# Project Tag Keys

## List Project Tag Keys

**GET** `/v1/organizations/apps/project_tag_keys`

List the organization's tag keys, newest first.

**Accepted credentials:** an organization-level Admin API key with the `read:project_tags` scope.

Every request must include the beta header `anthropic-beta: ce-project-tags-2026-10-09`. The SDKs and the `ant` CLI send it for you. A request without it, or from an organization that doesn't have access to project tags, returns `404`. The Admin API for project tags is in beta for eligible Claude Enterprise organizations. See [Before you begin](https://platform.claude.com/docs/en/manage-claude/project-tags?sdk=http#before-you-begin).
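Because a missing beta header and a lack of access both return `404`, it can help to probe access with a request that is known to send the header. This is a minimal sketch, assuming `ANTHROPIC_API_KEY` holds an Admin API key with the `read:project_tags` scope. The function name `check_project_tags_access` and its messages are hypothetical.

```bash
# Hypothetical helper: probe access with a one-item list request.
check_project_tags_access() {
  local code
  # -o discards the body; -w prints only the HTTP status code.
  code=$(curl -sS -o /dev/null -w '%{http_code}' \
    'https://api.anthropic.com/v1/organizations/apps/project_tag_keys?limit=1' \
    -H 'anthropic-version: 2026-10-21' \
    -H 'anthropic-beta: ce-project-tags-2026-10-09' \
    -H "Authorization: Bearer $ANTHROPIC_API_KEY") || return 1

  case "$code" in
    200) echo "access confirmed" ;;
    # The beta header was sent, so a 404 likely means the organization lacks access.
    404) echo "organization may not have access to project tags" >&2; return 1 ;;
    *) echo "unexpected HTTP status: $code" >&2; return 1 ;;
  esac
}
```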

### Query parameters

- `include_archived: optional boolean`

  Whether to include archived tag keys. Defaults to `false`.

  default: false

- `limit: optional number`

  Number of items to return per page.

  Defaults to `20`. Ranges from `1` to `1000`.

  default: 20, minimum: 1, maximum: 1000

- `page: optional string`

  Cursor from the previous response's `next_page`. Send it with the same `include_archived` value as that request; otherwise, the request returns `400`.

  maxLength: 1024

### Headers

- `"anthropic-version": optional string`

  The version of the Claude API you want to use.

  Read more about [versioning and our version history](https://platform.claude.com/docs/en/api/versioning?sdk=http).

- `"anthropic-beta": array of AnthropicBeta`

  This endpoint is in beta: requests must send `ce-project-tags-2026-10-09` in this header.

  - `string`

  - `"computer-use-2024-10-22"`

  - `"computer-use-2025-01-24"`

  - `"output-128k-2025-02-19"`

  - `"mcp-client-2025-04-04"`

  - `"mcp-client-2025-11-20"`

  - `"dev-full-thinking-2025-05-14"`

  - `"interleaved-thinking-2025-05-14"`

  - `"code-execution-2025-05-22"`

  - `"context-1m-2025-08-07"`

  - `"context-management-2025-06-27"`

  - `"model-context-window-exceeded-2025-08-26"`

  - `"fast-mode-2026-02-01"`

  - `"output-300k-2026-03-24"`

  - `"user-profiles-2026-03-24"`

  - `"user-profiles-2026-08-18"`

  - `"user-profiles-2026-09-04"`

  - `"advisor-tool-2026-03-01"`

  - `"managed-agents-2026-04-01"`

  - `"dreaming-2026-04-21"`

  - `"thinking-token-count-2026-05-13"`

  - `"server-side-fallback-2026-06-01"`

  - `"server-side-fallback-2026-07-01"`

  - `"fallback-credit-2026-06-01"`

  - `"fallback-credit-2026-07-01"`

  - `"agent-memory-2026-07-22"`

  - `"mid-conversation-tool-changes-2026-07-01"`

  - `"compact-2026-01-12"`

  - `"computer-use-2025-11-24"`

  - `"mcp-tunnels-2026-06-22"`

  - `"structured-outputs-2025-11-13"`

  - `"task-budgets-2026-03-13"`

  - `"thinking-display-updates-2026-08-18"`

  - `"mid-conversation-output-config-2026-07-01"`

  - `"thinking-binding-controls-2026-08-01"`

  - `"mid-conversation-system-clear-at-2026-08-21"`

  - `"compact-2026-09-04"`

  - `"inline-tools-2026-09-15"`

  - `"mcp-client-2026-09-15"`

  - `"ce-plugins-2026-09-01"`

  - `"spend-limit-reads-2026-09-26"`

  - `"telemetry-destinations-2026-08-11"`

  - `"webhooks-2026-10-07"`

  - `"admin-user-sign-out-2026-10-08"`

  - `"message-threads-2026-08-12"`

  - `"analytics-usage-cost-2026-08-24"`

  - `"experimental-claude-tag-2026-10-21"`

  - `"admin-ip-allowlist-2026-10-22"`

  - `"ce-claude-code-managed-settings-2026-10-06"`

  - `"ce-connectors-2026-09-16"`

  - `"ce-project-tags-2026-10-09"`

  - `"efs-2026-10-01"`

  - `"google-managed-data-controls-2026-09-01"`

  - `"mcp-client-2026-11-21"`

  - `"platform-efs-attestation-2026-11-05"`

  - `"resumption-2026-10-08"`

  - `"thinking-display-titles-2026-12-01"`

  - `"user-profiles-billing-2026-10-01"`

### Returns

- `data: array of BetaProjectTagKey`

  Tag keys on this page, newest first.

  - `type: "project_tag_key"`

    Object type. Always `project_tag_key`.

    default: project_tag_key

  - `id: string`

    ID of the tag key (prefixed `tkey_`).

  - `allow_any_value: boolean`

    Whether a project can be given a value that is not on the key's list. If `true`, a project can be given any valid value except the archived values on the key's list. If `false`, it can be given only the active values on the key's list.

  - `allow_on_chats_and_sessions: boolean`

    Whether the tag key is also allowed on chats and sessions. Always `false` while the key is archived.

  - `archived_at: string or null`

    RFC 3339 datetime at which the tag key was archived, or `null` while it is active.

    format: date-time

  - `created_at: string`

    RFC 3339 datetime at which the tag key was created.

    format: date-time

  - `key: string`

    The key's name, as it appears in a project's `tags`.

- `next_page: string or null`

  Opaque cursor for the next page, or `null` if there are no more results. Pass it as `page`.

### Errors

Any method can also return the general [HTTP errors](https://platform.claude.com/docs/en/api/errors?sdk=http).

Each code below is the value of `error.details.error_code` in the response body.

- `cmek_key_disabled` (HTTP status 400)

  The workspace's customer-managed encryption key is disabled or revoked. Re-enable the key, then retry.

- `sandbox_egress_restricted` (HTTP status 403)

  The request came from a Claude sandbox with restricted network access, and such sandboxes are not allowed to make this request. Send it from outside the sandbox, or from a sandbox with unrestricted network access.
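A client can branch on `error.details.error_code` rather than on the HTTP status alone. The sketch below assumes `jq` is installed and that general HTTP errors may carry no such code. The function name `explain_project_tags_error` and its messages are hypothetical.

```bash
# Hypothetical helper: read an error response body on stdin and suggest a next step.
explain_project_tags_error() {
  local code
  # "// empty" prints nothing when the field is missing or null.
  code=$(jq -r '.error.details.error_code // empty') || return 1

  case "$code" in
    cmek_key_disabled) echo "re-enable the encryption key, then retry" ;;
    sandbox_egress_restricted) echo "send the request from outside the restricted sandbox" ;;
    # Assumption: a general HTTP error may not include an error code.
    "") echo "no error code; handle as a general HTTP error" ;;
    *) echo "unhandled error code: $code" ;;
  esac
}
```

Pipe a saved error body into it, for example `explain_project_tags_error < response.json`, where `response.json` is a hypothetical file name.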

### Example

```bash
# ANTHROPIC_API_KEY must be an organization-level Admin API key with the read:project_tags scope.
curl https://api.anthropic.com/v1/organizations/apps/project_tag_keys \
    -H 'anthropic-version: 2026-10-21' \
    -H 'anthropic-beta: ce-project-tags-2026-10-09' \
    -H "Authorization: Bearer $ANTHROPIC_API_KEY"
```

#### Response (200)

```json
{
  "data": [
    {
      "id": "id",
      "allow_any_value": true,
      "allow_on_chats_and_sessions": true,
      "archived_at": "2019-12-27T18:11:19.117Z",
      "created_at": "2019-12-27T18:11:19.117Z",
      "key": "key",
      "type": "project_tag_key"
    }
  ],
  "next_page": "next_page"
}
```
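To fetch every tag key, pass `next_page` back as `page` until it is `null`, keeping `include_archived` the same on each request. This is a minimal sketch, assuming `jq` is installed and that booleans are sent as `true` or `false` in the query string. The function name `list_all_tag_keys` is hypothetical.

```bash
# Hypothetical helper: print "<id><TAB><key>" for every tag key.
# Usage: list_all_tag_keys [true|false]   (value of include_archived)
list_all_tag_keys() {
  local include_archived="${1:-false}" page="" body
  while :; do
    # Rebuild the query each time so include_archived never changes between pages.
    # Assumption: booleans are serialized as "true" or "false".
    set -- --data-urlencode "include_archived=$include_archived" --data-urlencode "limit=1000"
    if [ -n "$page" ]; then
      set -- "$@" --data-urlencode "page=$page"
    fi

    # -G sends the data as a query string; -f fails on HTTP errors.
    body=$(curl -fsS -G 'https://api.anthropic.com/v1/organizations/apps/project_tag_keys' "$@" \
      -H 'anthropic-version: 2026-10-21' \
      -H 'anthropic-beta: ce-project-tags-2026-10-09' \
      -H "Authorization: Bearer $ANTHROPIC_API_KEY") || return 1

    printf '%s\n' "$body" | jq -r '.data[] | [.id, .key] | @tsv'

    # A null next_page becomes an empty string, which ends the loop.
    page=$(printf '%s\n' "$body" | jq -r '.next_page // empty')
    [ -n "$page" ] || break
  done
}
```

The cursor is opaque, so the sketch URL-encodes it with `--data-urlencode` instead of concatenating it into the URL.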

## Get Project Tag Key

**GET** `/v1/organizations/apps/project_tag_keys/{project_tag_key_id}`

Retrieve a tag key, archived or not.

**Accepted credentials:** an organization-level Admin API key with the `read:project_tags` scope.

Every request must include the beta header `anthropic-beta: ce-project-tags-2026-10-09`. The SDKs and the `ant` CLI send it for you. A request without it, or from an organization that doesn't have access to project tags, returns `404`. The Admin API for project tags is in beta for eligible Claude Enterprise organizations. See [Before you begin](https://platform.claude.com/docs/en/manage-claude/project-tags?sdk=http#before-you-begin).

### Path parameters

- `project_tag_key_id: string`

  ID of the tag key (prefixed `tkey_`).

### Headers

- `"anthropic-version": optional string`

  The version of the Claude API you want to use.

  Read more about [versioning and our version history](https://platform.claude.com/docs/en/api/versioning?sdk=http).

- `"anthropic-beta": array of AnthropicBeta`

  This endpoint is in beta: requests must send `ce-project-tags-2026-10-09` in this header.

  - `string`

  - `"computer-use-2024-10-22"`

  - `"computer-use-2025-01-24"`

  - `"output-128k-2025-02-19"`

  - `"mcp-client-2025-04-04"`

  - `"mcp-client-2025-11-20"`

  - `"dev-full-thinking-2025-05-14"`

  - `"interleaved-thinking-2025-05-14"`

  - `"code-execution-2025-05-22"`

  - `"context-1m-2025-08-07"`

  - `"context-management-2025-06-27"`

  - `"model-context-window-exceeded-2025-08-26"`

  - `"fast-mode-2026-02-01"`

  - `"output-300k-2026-03-24"`

  - `"user-profiles-2026-03-24"`

  - `"user-profiles-2026-08-18"`

  - `"user-profiles-2026-09-04"`

  - `"advisor-tool-2026-03-01"`

  - `"managed-agents-2026-04-01"`

  - `"dreaming-2026-04-21"`

  - `"thinking-token-count-2026-05-13"`

  - `"server-side-fallback-2026-06-01"`

  - `"server-side-fallback-2026-07-01"`

  - `"fallback-credit-2026-06-01"`

  - `"fallback-credit-2026-07-01"`

  - `"agent-memory-2026-07-22"`

  - `"mid-conversation-tool-changes-2026-07-01"`

  - `"compact-2026-01-12"`

  - `"computer-use-2025-11-24"`

  - `"mcp-tunnels-2026-06-22"`

  - `"structured-outputs-2025-11-13"`

  - `"task-budgets-2026-03-13"`

  - `"thinking-display-updates-2026-08-18"`

  - `"mid-conversation-output-config-2026-07-01"`

  - `"thinking-binding-controls-2026-08-01"`

  - `"mid-conversation-system-clear-at-2026-08-21"`

  - `"compact-2026-09-04"`

  - `"inline-tools-2026-09-15"`

  - `"mcp-client-2026-09-15"`

  - `"ce-plugins-2026-09-01"`

  - `"spend-limit-reads-2026-09-26"`

  - `"telemetry-destinations-2026-08-11"`

  - `"webhooks-2026-10-07"`

  - `"admin-user-sign-out-2026-10-08"`

  - `"message-threads-2026-08-12"`

  - `"analytics-usage-cost-2026-08-24"`

  - `"experimental-claude-tag-2026-10-21"`

  - `"admin-ip-allowlist-2026-10-22"`

  - `"ce-claude-code-managed-settings-2026-10-06"`

  - `"ce-connectors-2026-09-16"`

  - `"ce-project-tags-2026-10-09"`

  - `"efs-2026-10-01"`

  - `"google-managed-data-controls-2026-09-01"`

  - `"mcp-client-2026-11-21"`

  - `"platform-efs-attestation-2026-11-05"`

  - `"resumption-2026-10-08"`

  - `"thinking-display-titles-2026-12-01"`

  - `"user-profiles-billing-2026-10-01"`

### Returns

- `BetaProjectTagKey object`

  One tag key the organization defined in claude.ai.

  - `type: "project_tag_key"`

    Object type. Always `project_tag_key`.

    default: project_tag_key

  - `id: string`

    ID of the tag key (prefixed `tkey_`).

  - `allow_any_value: boolean`

    Whether a project can be given a value that is not on the key's list. If `true`, a project can be given any valid value except the archived values on the key's list. If `false`, it can be given only the active values on the key's list.

  - `allow_on_chats_and_sessions: boolean`

    Whether the tag key is also allowed on chats and sessions. Always `false` while the key is archived.

  - `archived_at: string or null`

    RFC 3339 datetime at which the tag key was archived, or `null` while it is active.

    format: date-time

  - `created_at: string`

    RFC 3339 datetime at which the tag key was created.

    format: date-time

  - `key: string`

    The key's name, as it appears in a project's `tags`.

### Errors

Any method can also return the general [HTTP errors](https://platform.claude.com/docs/en/api/errors?sdk=http).

Each code below is the value of `error.details.error_code` in the response body.

- `cmek_key_disabled` (HTTP status 400)

  The workspace's customer-managed encryption key is disabled or revoked. Re-enable the key, then retry.

- `sandbox_egress_restricted` (HTTP status 403)

  The request came from a Claude sandbox with restricted network access, and such sandboxes are not allowed to make this request. Send it from outside the sandbox, or from a sandbox with unrestricted network access.

### Example

```bash
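# ANTHROPIC_API_KEY must be an organization-level Admin API key with the read:project_tags scope.
curl "https://api.anthropic.com/v1/organizations/apps/project_tag_keys/$PROJECT_TAG_KEY_ID" \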
    -H 'anthropic-version: 2026-10-21' \
    -H 'anthropic-beta: ce-project-tags-2026-10-09' \
    -H "Authorization: Bearer $ANTHROPIC_API_KEY"
```

#### Response (200)

```json
{
  "id": "id",
  "allow_any_value": true,
  "allow_on_chats_and_sessions": true,
  "archived_at": "2019-12-27T18:11:19.117Z",
  "created_at": "2019-12-27T18:11:19.117Z",
  "key": "key",
  "type": "project_tag_key"
}
```
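Since this endpoint returns archived keys too, a caller will usually want to inspect `archived_at` and `allow_any_value` before working with the key's values. The following sketch assumes `jq` is installed. The function name `describe_tag_key` and its output format are hypothetical.

```bash
# Hypothetical helper: summarize a tag key's state on one line.
# Usage: describe_tag_key "$PROJECT_TAG_KEY_ID"
describe_tag_key() {
  local body
  body=$(curl -fsS "https://api.anthropic.com/v1/organizations/apps/project_tag_keys/$1" \
    -H 'anthropic-version: 2026-10-21' \
    -H 'anthropic-beta: ce-project-tags-2026-10-09' \
    -H "Authorization: Bearer $ANTHROPIC_API_KEY") || return 1

  # archived_at is null while the key is active.
  printf '%s\n' "$body" | jq -r '
    (if .archived_at == null then "active" else "archived" end) as $state
    | (if .allow_any_value then "any value" else "listed values only" end) as $mode
    | "\(.key): \($state), \($mode)"'
}
```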

## Domain types

### Beta Project Tag Key

- `BetaProjectTagKey object`

  One tag key the organization defined in claude.ai.

  - `type: "project_tag_key"`

    Object type. Always `project_tag_key`.

    default: project_tag_key

  - `id: string`

    ID of the tag key (prefixed `tkey_`).

  - `allow_any_value: boolean`

    Whether a project can be given a value that is not on the key's list. If `true`, a project can be given any valid value except the archived values on the key's list. If `false`, it can be given only the active values on the key's list.

  - `allow_on_chats_and_sessions: boolean`

    Whether the tag key is also allowed on chats and sessions. Always `false` while the key is archived.

  - `archived_at: string or null`

    RFC 3339 datetime at which the tag key was archived, or `null` while it is active.

    format: date-time

  - `created_at: string`

    RFC 3339 datetime at which the tag key was created.

    format: date-time

  - `key: string`

    The key's name, as it appears in a project's `tags`.

### Beta Tag Key Archived Error Details

- `BetaTagKeyArchivedErrorDetails object`

  - `error_code: "tag_key_archived"`

### Beta Tag Key Not List Error Details

- `BetaTagKeyNotListErrorDetails object`

  - `error_code: "tag_key_not_list"`

### Beta Tag Value Archived Error Details

- `BetaTagValueArchivedErrorDetails object`

  - `error_code: "tag_value_archived"`

### Beta Tag Value Not On List Error Details

- `BetaTagValueNotOnListErrorDetails object`

  - `error_code: "tag_value_not_on_list"`

### Beta Too Many Listed Tag Values Error Details

- `BetaTooManyListedTagValuesErrorDetails object`

  - `error_code: "too_many_listed_tag_values"`

### Beta Too Many Unlisted Tag Values Error Details

- `BetaTooManyUnlistedTagValuesErrorDetails object`

  - `error_code: "too_many_unlisted_tag_values"`

### Beta Unknown Tag Key Error Details

- `BetaUnknownTagKeyErrorDetails object`

  - `error_code: "unknown_tag_key"`

## Errors

### tag_key_archived

HTTP status 400

- `error_code: "tag_key_archived"`

  The tag key is archived. Values cannot be added to it, and a project's value for it can only be removed or sent back unchanged.

  - `details: BetaTagKeyArchivedErrorDetails`

    - `error_code: "tag_key_archived"`

### tag_key_not_list

HTTP status 400

- `error_code: "tag_key_not_list"`

  The tag key accepts any value, so this API does not list its values or add values to it. An owner can switch it to a list in claude.ai's settings.

  - `details: BetaTagKeyNotListErrorDetails`

    - `error_code: "tag_key_not_list"`

### tag_value_archived

HTTP status 400

- `error_code: "tag_value_archived"`

  The tag key accepts any value except the archived values on its list, and this value is one of them. Only a project that already has the value can keep it. Use another value.

  - `details: BetaTagValueArchivedErrorDetails`

    - `error_code: "tag_value_archived"`

### tag_value_not_on_list

HTTP status 400

- `error_code: "tag_value_not_on_list"`

  The tag key accepts only its active listed values, or the value the project already has. Add the value to the list first; an archived value must be made active again in claude.ai's settings.

  - `details: BetaTagValueNotOnListErrorDetails`

    - `error_code: "tag_value_not_on_list"`

### too_many_listed_tag_values

HTTP status 400

- `error_code: "too_many_listed_tag_values"`

  The tag key already has the maximum number of active values on its list. Archive values in claude.ai's settings first.

  - `details: BetaTooManyListedTagValuesErrorDetails`

    - `error_code: "too_many_listed_tag_values"`

### too_many_unlisted_tag_values

HTTP status 400

- `error_code: "too_many_unlisted_tag_values"`

  The tag key accepts any value and has reached its limit of distinct values that are not on its list. Use a value the key has had before, use another tag key, or have an owner switch the key to a list in claude.ai's settings and add the value to that list.

  - `details: BetaTooManyUnlistedTagValuesErrorDetails`

    - `error_code: "too_many_unlisted_tag_values"`

### unknown_tag_key

HTTP status 400

- `error_code: "unknown_tag_key"`

  A key in `tags` does not exactly match the name of one of the organization's tag keys (case-sensitive).

  - `details: BetaUnknownTagKeyErrorDetails`

    - `error_code: "unknown_tag_key"`
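The rules behind `tag_key_archived`, `tag_value_archived`, and `tag_value_not_on_list` can be read together as one decision about whether a project may be given a value. This sketch restates them; it ignores the `too_many_*` limits and value validation, and the function name and arguments are hypothetical.

```bash
# Hypothetical helper: print the error code of the first rule below that a value assignment breaks, or "none".
# Arguments:
#   $1  key is archived                     (true|false)
#   $2  key's allow_any_value               (true|false)
#   $3  value's state on the key's list     (active|archived|unlisted)
#   $4  project already has this value      (true|false)
predict_tag_value_error() {
  local key_archived="$1" allow_any="$2" value_state="$3" unchanged="$4"

  if [ "$unchanged" = true ]; then
    echo none                      # a project can keep the value it already has
  elif [ "$key_archived" = true ]; then
    echo tag_key_archived          # only removal or an unchanged value is allowed
  elif [ "$allow_any" = true ]; then
    if [ "$value_state" = archived ]; then
      echo tag_value_archived      # any value except archived listed values
    else
      echo none
    fi
  elif [ "$value_state" = active ]; then
    echo none
  else
    echo tag_value_not_on_list     # list-only keys accept only active listed values
  fi
}
```

For keys that accept any value, this API does not list values, so the state passed as the third argument has to come from another source.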

## Project Tag Keys › Values

### List Project Tag Values

**GET** `/v1/organizations/apps/project_tag_keys/{project_tag_key_id}/values`

List the values on a tag key's list, ordered by their lowercase form.

If the key's `allow_any_value` is `true`, the request returns a `400` with error code `tag_key_not_list`, even if the key still has a list from before it was switched to allow any value.

**Accepted credentials:** an organization-level Admin API key with the `read:project_tags` scope.

Every request must include the beta header `anthropic-beta: ce-project-tags-2026-10-09`. The SDKs and the `ant` CLI send it for you. A request without it, or from an organization that doesn't have access to project tags, returns `404`. The Admin API for project tags is in beta for eligible Claude Enterprise organizations. See [Before you begin](https://platform.claude.com/docs/en/manage-claude/project-tags?sdk=http#before-you-begin).

#### Path parameters

- `project_tag_key_id: string`

  ID of the tag key (prefixed `tkey_`).

#### Query parameters

- `include_archived: optional boolean`

  Whether to include archived values. Defaults to `false`.

  default: false

- `limit: optional number`

  Number of items to return per page.

  Defaults to `20`. Ranges from `1` to `100`.

  default: 20, minimum: 1, maximum: 100

- `page: optional string`

  Cursor from the previous response's `next_page`. Send it with the same `include_archived` and `prefix` values as that request; otherwise, the request returns `400`.

  maxLength: 48000

- `prefix: optional string`

  Return only values that begin with this text, ignoring letter case. Must be 1 to 256 characters.

  minLength: 1, maxLength: 256

#### Headers

- `"anthropic-version": optional string`

  The version of the Claude API you want to use.

  Read more about [versioning and our version history](https://platform.claude.com/docs/en/api/versioning?sdk=http).

- `"anthropic-beta": array of AnthropicBeta`

  This endpoint is in beta: requests must send `ce-project-tags-2026-10-09` in this header.

  - `string`

  - `"computer-use-2024-10-22"`

  - `"computer-use-2025-01-24"`

  - `"output-128k-2025-02-19"`

  - `"mcp-client-2025-04-04"`

  - `"mcp-client-2025-11-20"`

  - `"dev-full-thinking-2025-05-14"`

  - `"interleaved-thinking-2025-05-14"`

  - `"code-execution-2025-05-22"`

  - `"context-1m-2025-08-07"`

  - `"context-management-2025-06-27"`

  - `"model-context-window-exceeded-2025-08-26"`

  - `"fast-mode-2026-02-01"`

  - `"output-300k-2026-03-24"`

  - `"user-profiles-2026-03-24"`

  - `"user-profiles-2026-08-18"`

  - `"user-profiles-2026-09-04"`

  - `"advisor-tool-2026-03-01"`

  - `"managed-agents-2026-04-01"`

  - `"dreaming-2026-04-21"`

  - `"thinking-token-count-2026-05-13"`

  - `"server-side-fallback-2026-06-01"`

  - `"server-side-fallback-2026-07-01"`

  - `"fallback-credit-2026-06-01"`

  - `"fallback-credit-2026-07-01"`

  - `"agent-memory-2026-07-22"`

  - `"mid-conversation-tool-changes-2026-07-01"`

  - `"compact-2026-01-12"`

  - `"computer-use-2025-11-24"`

  - `"mcp-tunnels-2026-06-22"`

  - `"structured-outputs-2025-11-13"`

  - `"task-budgets-2026-03-13"`

  - `"thinking-display-updates-2026-08-18"`

  - `"mid-conversation-output-config-2026-07-01"`

  - `"thinking-binding-controls-2026-08-01"`

  - `"mid-conversation-system-clear-at-2026-08-21"`

  - `"compact-2026-09-04"`

  - `"inline-tools-2026-09-15"`

  - `"mcp-client-2026-09-15"`

  - `"ce-plugins-2026-09-01"`

  - `"spend-limit-reads-2026-09-26"`

  - `"telemetry-destinations-2026-08-11"`

  - `"webhooks-2026-10-07"`

  - `"admin-user-sign-out-2026-10-08"`

  - `"message-threads-2026-08-12"`

  - `"analytics-usage-cost-2026-08-24"`

  - `"experimental-claude-tag-2026-10-21"`

  - `"admin-ip-allowlist-2026-10-22"`

  - `"ce-claude-code-managed-settings-2026-10-06"`

  - `"ce-connectors-2026-09-16"`

  - `"ce-project-tags-2026-10-09"`

  - `"efs-2026-10-01"`

  - `"google-managed-data-controls-2026-09-01"`

  - `"mcp-client-2026-11-21"`

  - `"platform-efs-attestation-2026-11-05"`

  - `"resumption-2026-10-08"`

  - `"thinking-display-titles-2026-12-01"`

  - `"user-profiles-billing-2026-10-01"`

#### Returns

- `data: array of BetaProjectTagValue`

  Listed values on this page, ordered by their lowercase form.

  - `type: "project_tag_value"`

    Object type. Always `project_tag_value`.

    default: project_tag_value

  - `archived_at: string or null`

    RFC 3339 datetime at which the value was archived, or `null` while it is active.

    format: date-time

  - `created_at: string`

    RFC 3339 datetime at which the tag key first had this value, whether it was added to the list or set on a project.

    format: date-time

  - `project_tag_key_id: string`

    ID of the tag key the value belongs to (prefixed `tkey_`).

  - `value: string`

    The value's text. Unique within its tag key and matched exactly, including letter case.

- `next_page: string or null`

  Opaque cursor for the next page, or `null` if there are no more results. Pass it as `page`.

#### Errors

Any method can also return the general [HTTP errors](https://platform.claude.com/docs/en/api/errors?sdk=http).

Each code below is the value of `error.details.error_code` in the response body.

- `cmek_key_disabled` (HTTP status 400)

  The workspace's customer-managed encryption key is disabled or revoked. Re-enable the key, then retry.

- `tag_key_not_list` (HTTP status 400)

  The tag key accepts any value, so this API does not list its values or add values to it. An owner can switch it to a list in claude.ai's settings.

- `sandbox_egress_restricted` (HTTP status 403)

  The request came from a Claude sandbox with restricted network access, and such sandboxes are not allowed to make this request. Send it from outside the sandbox, or from a sandbox with unrestricted network access.

#### Example

```bash
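# ANTHROPIC_API_KEY must be an organization-level Admin API key with the read:project_tags scope.
curl "https://api.anthropic.com/v1/organizations/apps/project_tag_keys/$PROJECT_TAG_KEY_ID/values" \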
    -H 'anthropic-version: 2026-10-21' \
    -H 'anthropic-beta: ce-project-tags-2026-10-09' \
    -H "Authorization: Bearer $ANTHROPIC_API_KEY"
```

##### Response (200)

```json
{
  "data": [
    {
      "archived_at": "2019-12-27T18:11:19.117Z",
      "created_at": "2019-12-27T18:11:19.117Z",
      "project_tag_key_id": "project_tag_key_id",
      "type": "project_tag_value",
      "value": "value"
    }
  ],
  "next_page": "next_page"
}
```
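To collect every active value that starts with a given text, repeat the request with the same `prefix` and pass `next_page` back as `page`. This is a minimal sketch, assuming `jq` is installed. The function name `list_values_with_prefix` is hypothetical.

```bash
# Hypothetical helper: print each active value that begins with a prefix.
# Usage: list_values_with_prefix "$PROJECT_TAG_KEY_ID" PREFIX
list_values_with_prefix() {
  local key_id="$1" prefix="$2" page="" body
  while :; do
    # prefix must be identical on every page; limit is capped at 100 here.
    set -- --data-urlencode "prefix=$prefix" --data-urlencode "limit=100"
    if [ -n "$page" ]; then
      set -- "$@" --data-urlencode "page=$page"
    fi

    # -G sends the data as a query string; -f fails on HTTP errors such as tag_key_not_list.
    body=$(curl -fsS -G "https://api.anthropic.com/v1/organizations/apps/project_tag_keys/$key_id/values" "$@" \
      -H 'anthropic-version: 2026-10-21' \
      -H 'anthropic-beta: ce-project-tags-2026-10-09' \
      -H "Authorization: Bearer $ANTHROPIC_API_KEY") || return 1

    printf '%s\n' "$body" | jq -r '.data[].value'

    # A null next_page becomes an empty string, which ends the loop.
    page=$(printf '%s\n' "$body" | jq -r '.next_page // empty')
    [ -n "$page" ] || break
  done
}
```

The `prefix` match ignores letter case while values themselves are case-sensitive, so the results can include values that differ only in case.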

### Add Project Tag Value

**POST** `/v1/organizations/apps/project_tag_keys/{project_tag_key_id}/values`

Add a value to a tag key's list. A value that's already on the list is returned unchanged. If that value is archived, it stays archived, so check `archived_at` in the response.

If the key's `allow_any_value` is `true`, the request returns a `400` with error code `tag_key_not_list`. If the key is archived, it returns a `400` with error code `tag_key_archived`.

**Accepted credentials:** an organization-level Admin API key with the `write:project_tags` scope.

Every request must include the beta header `anthropic-beta: ce-project-tags-2026-10-09`. The SDKs and the `ant` CLI send it for you. A request without it, or from an organization that doesn't have access to project tags, returns `404`. The Admin API for project tags is in beta for eligible Claude Enterprise organizations. See [Before you begin](https://platform.claude.com/docs/en/manage-claude/project-tags?sdk=http#before-you-begin).

A write that returns `503` may still have been applied. Retrying it is safe.
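Repeating the request does no harm because a value that is already on the list is returned unchanged. The sketch below retries only on `503`, with exponential backoff. The function name, the limit of four attempts, and the delays are assumptions for illustration, not API requirements.

```bash
# Hypothetical helper: POST a JSON body, retrying only on HTTP 503.
# Usage: post_tag_value_with_retry "$PROJECT_TAG_KEY_ID" '{"value": "x"}'
post_tag_value_with_retry() {
  local key_id="$1" payload="$2" attempt=1 response code
  while :; do
    # -w appends the status code as the last line of the output.
    response=$(curl -sS -w '\n%{http_code}' \
      "https://api.anthropic.com/v1/organizations/apps/project_tag_keys/$key_id/values" \
      -H 'Content-Type: application/json' \
      -H 'anthropic-version: 2026-10-21' \
      -H 'anthropic-beta: ce-project-tags-2026-10-09' \
      -H "Authorization: Bearer $ANTHROPIC_API_KEY" \
      -d "$payload") || return 1
    code=$(printf '%s\n' "$response" | tail -n 1)

    # Assumption: give up after four attempts.
    if [ "$code" != 503 ] || [ "$attempt" -ge 4 ]; then
      break
    fi
    sleep $((1 << attempt))   # assumed backoff: 2, 4, then 8 seconds
    attempt=$((attempt + 1))
  done

  # Print the body without the status line; succeed only on 200.
  printf '%s\n' "$response" | sed '$d'
  [ "$code" = 200 ]
}
```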

#### Path parameters

- `project_tag_key_id: string`

  ID of the tag key (prefixed `tkey_`).

#### Headers

- `"anthropic-version": optional string`

  The version of the Claude API you want to use.

  Read more about [versioning and our version history](https://platform.claude.com/docs/en/api/versioning?sdk=http).

- `"anthropic-beta": array of AnthropicBeta`

  This endpoint is in beta: requests must send `ce-project-tags-2026-10-09` in this header.

  - `string`

  - `"computer-use-2024-10-22"`

  - `"computer-use-2025-01-24"`

  - `"output-128k-2025-02-19"`

  - `"mcp-client-2025-04-04"`

  - `"mcp-client-2025-11-20"`

  - `"dev-full-thinking-2025-05-14"`

  - `"interleaved-thinking-2025-05-14"`

  - `"code-execution-2025-05-22"`

  - `"context-1m-2025-08-07"`

  - `"context-management-2025-06-27"`

  - `"model-context-window-exceeded-2025-08-26"`

  - `"fast-mode-2026-02-01"`

  - `"output-300k-2026-03-24"`

  - `"user-profiles-2026-03-24"`

  - `"user-profiles-2026-08-18"`

  - `"user-profiles-2026-09-04"`

  - `"advisor-tool-2026-03-01"`

  - `"managed-agents-2026-04-01"`

  - `"dreaming-2026-04-21"`

  - `"thinking-token-count-2026-05-13"`

  - `"server-side-fallback-2026-06-01"`

  - `"server-side-fallback-2026-07-01"`

  - `"fallback-credit-2026-06-01"`

  - `"fallback-credit-2026-07-01"`

  - `"agent-memory-2026-07-22"`

  - `"mid-conversation-tool-changes-2026-07-01"`

  - `"compact-2026-01-12"`

  - `"computer-use-2025-11-24"`

  - `"mcp-tunnels-2026-06-22"`

  - `"structured-outputs-2025-11-13"`

  - `"task-budgets-2026-03-13"`

  - `"thinking-display-updates-2026-08-18"`

  - `"mid-conversation-output-config-2026-07-01"`

  - `"thinking-binding-controls-2026-08-01"`

  - `"mid-conversation-system-clear-at-2026-08-21"`

  - `"compact-2026-09-04"`

  - `"inline-tools-2026-09-15"`

  - `"mcp-client-2026-09-15"`

  - `"ce-plugins-2026-09-01"`

  - `"spend-limit-reads-2026-09-26"`

  - `"telemetry-destinations-2026-08-11"`

  - `"webhooks-2026-10-07"`

  - `"admin-user-sign-out-2026-10-08"`

  - `"message-threads-2026-08-12"`

  - `"analytics-usage-cost-2026-08-24"`

  - `"experimental-claude-tag-2026-10-21"`

  - `"admin-ip-allowlist-2026-10-22"`

  - `"ce-claude-code-managed-settings-2026-10-06"`

  - `"ce-connectors-2026-09-16"`

  - `"ce-project-tags-2026-10-09"`

  - `"efs-2026-10-01"`

  - `"google-managed-data-controls-2026-09-01"`

  - `"mcp-client-2026-11-21"`

  - `"platform-efs-attestation-2026-11-05"`

  - `"resumption-2026-10-08"`

  - `"thinking-display-titles-2026-12-01"`

  - `"user-profiles-billing-2026-10-01"`

#### Body parameters

- `value: string`

  The value to add, 1 to 256 characters. A value that's already on the list (compared exactly, including letter case) is returned unchanged. If that value is archived, it stays archived, so check `archived_at` in the response.

  minLength: 1, maxLength: 256

#### Returns

- `BetaProjectTagValue object`

  One of a tag key's listed values.

  - `type: "project_tag_value"`

    Object type. Always `project_tag_value`.

    default: project_tag_value

  - `archived_at: string or null`

    RFC 3339 datetime at which the value was archived, or `null` while it is active.

    format: date-time

  - `created_at: string`

    RFC 3339 datetime at which the tag key first had this value, whether it was added to the list or set on a project.

    format: date-time

  - `project_tag_key_id: string`

    ID of the tag key the value belongs to (prefixed `tkey_`).

  - `value: string`

    The value's text. Unique within its tag key and matched exactly, including letter case.

#### Errors

Any method can also return the general [HTTP errors](https://platform.claude.com/docs/en/api/errors?sdk=http).

Each code below is the value of `error.details.error_code` in the response body.

- `cmek_key_disabled` (HTTP status 400)

  The workspace's customer-managed encryption key is disabled or revoked. Re-enable the key, then retry.

- `invalid_tag_value` (HTTP status 400)

  A tag value is invalid. A valid value is a string of 1 to 256 characters with no leading or trailing whitespace, no `anthropic:` prefix in any letter case, and no control, line-break, invisible, or blank-looking characters. A project's tags also accept `null`, which removes a key's value.

- `tag_key_archived` (HTTP status 400)

  The tag key is archived. Values cannot be added to it, and a project's value for it can only be removed or sent back unchanged.

- `tag_key_not_list` (HTTP status 400)

  The tag key accepts any value, so this API does not list its values or add values to it. An owner can switch it to a list in claude.ai's settings.

- `too_many_listed_tag_values` (HTTP status 400)

  The tag key already has the maximum number of active values on its list. Archive values in claude.ai's settings first.

- `sandbox_egress_restricted` (HTTP status 403)

  The request came from a Claude sandbox with restricted network access, and such sandboxes are not allowed to make this request. Send it from outside the sandbox, or from a sandbox with unrestricted network access.
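Some `invalid_tag_value` errors can be caught before sending the request. This partial check covers length, surrounding whitespace, control characters, and the reserved prefix; it does not detect invisible or blank-looking characters, so the API remains the final judge. The function name is hypothetical, and it needs a UTF-8 locale so that the shell counts characters rather than bytes.

```bash
# Hypothetical pre-check: return 0 if a value passes the rules checked here.
looks_like_valid_tag_value() {
  local value="$1" lower

  # Reject values outside 1 to 256 characters.
  if [ "${#value}" -lt 1 ] || [ "${#value}" -gt 256 ]; then
    return 1
  fi

  # Reject leading or trailing whitespace and any control character (tabs and newlines included).
  case "$value" in
    [[:space:]]* | *[[:space:]] | *[[:cntrl:]]*) return 1 ;;
  esac

  # Reject the reserved prefix in any letter case.
  lower=$(printf '%s' "$value" | tr '[:upper:]' '[:lower:]')
  case "$lower" in
    anthropic:*) return 1 ;;
  esac

  return 0
}
```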

#### Example

```bash
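# ANTHROPIC_API_KEY must be an organization-level Admin API key with the write:project_tags scope.
curl "https://api.anthropic.com/v1/organizations/apps/project_tag_keys/$PROJECT_TAG_KEY_ID/values" \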
    -H 'Content-Type: application/json' \
    -H 'anthropic-version: 2026-10-21' \
    -H 'anthropic-beta: ce-project-tags-2026-10-09' \
    -H "Authorization: Bearer $ANTHROPIC_API_KEY" \
    -d '{
          "value": "x"
        }'
```

##### Response (200)

```json
{
  "archived_at": "2019-12-27T18:11:19.117Z",
  "created_at": "2019-12-27T18:11:19.117Z",
  "project_tag_key_id": "project_tag_key_id",
  "type": "project_tag_value",
  "value": "value"
}
```
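A `200` response does not guarantee that the value is active, so a caller should check `archived_at`. This is a minimal sketch, assuming `jq` is installed. The function name `add_tag_value`, its messages, and its exit codes are hypothetical.

```bash
# Hypothetical helper: add a value and report whether it is active.
# Usage: add_tag_value "$PROJECT_TAG_KEY_ID" VALUE
# Assumed exit codes: 0 active, 1 request failed, 2 value is archived.
add_tag_value() {
  local key_id="$1" value="$2" payload body archived_at

  # Build the body with jq so quotes and backslashes in the value are escaped.
  payload=$(jq -n --arg value "$value" '{value: $value}') || return 1

  body=$(curl -fsS "https://api.anthropic.com/v1/organizations/apps/project_tag_keys/$key_id/values" \
    -H 'Content-Type: application/json' \
    -H 'anthropic-version: 2026-10-21' \
    -H 'anthropic-beta: ce-project-tags-2026-10-09' \
    -H "Authorization: Bearer $ANTHROPIC_API_KEY" \
    -d "$payload") || return 1

  # archived_at is null for an active value, which becomes an empty string here.
  archived_at=$(printf '%s\n' "$body" | jq -r '.archived_at // empty')
  if [ -n "$archived_at" ]; then
    echo "value was archived at $archived_at" >&2
    return 2
  fi
  echo "value is active"
}
```

An archived value must be made active again in claude.ai's settings; adding it again through this endpoint leaves it archived.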