---
title: Projects
url: https://platform.claude.com/docs/en/api/beta/organization/providers/google/projects
---

# Projects

## Projects › Data Controls

### Get Google-Managed Project Data Controls

**GET** `/v1/organizations/providers/google/projects/{project_number}/data_controls`

Get a Google Cloud project's encryption keys and storage buckets for Claude on Google Cloud's Agent Platform, with each region's status.

Your organization must have proved that it owns the project.

#### Path parameters

- `project_number: string`

  The Google Cloud project's number, such as `123456789012`, not its project ID.
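
The path takes the numeric project number, so a project ID has to be converted first. A minimal sketch, assuming the `gcloud` CLI is installed and signed in to an account that can read the project. `resolve_project_number` is a hypothetical helper name.

```bash
# Hypothetical helper: print the project number for a project number or ID.
resolve_project_number() {
  case "$1" in
    '')
      echo 'usage: resolve_project_number PROJECT' >&2
      return 1
      ;;
    *[!0-9]*)
      # Contains a non-digit, so treat it as a project ID.
      # Assumption: gcloud is installed and authenticated.
      gcloud projects describe "$1" --format='value(projectNumber)'
      ;;
    *)
      # All digits: already a project number.
      printf '%s\n' "$1"
      ;;
  esac
}
```

For example, `PROJECT_NUMBER=$(resolve_project_number my-project)` sets the variable from a hypothetical project ID `my-project`.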

#### Headers

- `"anthropic-version": optional string`

  The version of the Claude API you want to use.

  Read more about [versioning and our version history](https://platform.claude.com/docs/en/api/versioning?sdk=http).

- `"anthropic-beta": array of AnthropicBeta`

  This endpoint is in beta: requests must send `google-managed-data-controls-2026-09-01` in this header.

  - `string`

  - `"computer-use-2024-10-22"`

  - `"computer-use-2025-01-24"`

  - `"output-128k-2025-02-19"`

  - `"mcp-client-2025-04-04"`

  - `"mcp-client-2025-11-20"`

  - `"dev-full-thinking-2025-05-14"`

  - `"interleaved-thinking-2025-05-14"`

  - `"code-execution-2025-05-22"`

  - `"context-1m-2025-08-07"`

  - `"context-management-2025-06-27"`

  - `"model-context-window-exceeded-2025-08-26"`

  - `"fast-mode-2026-02-01"`

  - `"output-300k-2026-03-24"`

  - `"user-profiles-2026-03-24"`

  - `"user-profiles-2026-08-18"`

  - `"user-profiles-2026-09-04"`

  - `"advisor-tool-2026-03-01"`

  - `"managed-agents-2026-04-01"`

  - `"dreaming-2026-04-21"`

  - `"thinking-token-count-2026-05-13"`

  - `"server-side-fallback-2026-06-01"`

  - `"server-side-fallback-2026-07-01"`

  - `"fallback-credit-2026-06-01"`

  - `"fallback-credit-2026-07-01"`

  - `"agent-memory-2026-07-22"`

  - `"mid-conversation-tool-changes-2026-07-01"`

  - `"compact-2026-01-12"`

  - `"computer-use-2025-11-24"`

  - `"mcp-tunnels-2026-06-22"`

  - `"structured-outputs-2025-11-13"`

  - `"task-budgets-2026-03-13"`

  - `"thinking-display-updates-2026-08-18"`

  - `"mid-conversation-output-config-2026-07-01"`

  - `"thinking-binding-controls-2026-08-01"`

  - `"mid-conversation-system-clear-at-2026-08-21"`

  - `"compact-2026-09-04"`

  - `"inline-tools-2026-09-15"`

  - `"mcp-client-2026-09-15"`

  - `"ce-plugins-2026-09-01"`

  - `"spend-limit-reads-2026-09-26"`

  - `"telemetry-destinations-2026-08-11"`

  - `"webhooks-2026-10-07"`

  - `"admin-user-sign-out-2026-10-08"`

  - `"message-threads-2026-08-12"`

  - `"analytics-usage-cost-2026-08-24"`

  - `"experimental-claude-tag-2026-10-21"`

  - `"admin-ip-allowlist-2026-10-22"`

  - `"ce-claude-code-managed-settings-2026-10-06"`

  - `"ce-connectors-2026-09-16"`

  - `"ce-project-tags-2026-10-09"`

  - `"efs-2026-10-01"`

  - `"google-managed-data-controls-2026-09-01"`

  - `"mcp-client-2026-11-21"`

  - `"platform-efs-attestation-2026-11-05"`

  - `"resumption-2026-10-08"`

  - `"thinking-display-titles-2026-12-01"`

  - `"user-profiles-billing-2026-10-01"`

#### Returns

- `BetaGoogleManagedProjectDataControls object`

  A Google Cloud project's encryption key and storage bucket settings for Claude on Google Cloud's Agent Platform. Your organization has one of these objects for each Google Cloud project that it has proved it owns. You can read and update it, but not create or delete it.

  Keys and buckets are set for each region. A request's region depends on the Google endpoint it is sent to:

  - `us` is the US multi-region endpoint and the regional endpoint of every location whose name starts with `us-`.

  - `eu` is the EU multi-region endpoint and the regional endpoint of every location whose name starts with `europe-`.

  - `sg` is the `asia-southeast1` regional endpoint.

  - `global` is the global endpoint, wherever Google serves the request.

  Anthropic may add regions.

  - `type: "google_managed_project_data_controls"`

    Object type. Always `google_managed_project_data_controls`.

    default: google_managed_project_data_controls

  - `cmek: BetaGoogleManagedProjectCMEKControl`

    The customer-managed encryption key control: the Google Cloud KMS key that you set for each region. It covers the project's requests that name no user profile, and requests that name a user profile with no key of its own for the project.

    - `BetaGoogleManagedProjectCMEKDisabled object`

      The control is off and has no keys.

      - `type: "disabled"`

        default: disabled

      - `retired_keys: array of BetaGoogleManagedProjectRetiredKey`

        Keys that a region has retired, earliest `expires_at` first.

        - `expires_at: string`

          When this entry is removed, in RFC 3339 format.

          format: date-time

        - `external_key_id: string`

          The ID of the retired External Key (`ekey_...`).

        - `region: string`

          The code of the region that retired the key.

    - `BetaGoogleManagedProjectCMEKEnabled object`

      The control is on and has a key for at least one region.

      - `type: "enabled"`

        default: enabled

      - `external_key_ids: map[string]`

        The ID of the External Key configured for each region (`ekey_...`), keyed by region code. A region with no key is left out.

      - `retired_keys: array of BetaGoogleManagedProjectRetiredKey`

        Keys that a region has retired, earliest `expires_at` first.

        - `expires_at: string`

          When this entry is removed, in RFC 3339 format.

          format: date-time

        - `external_key_id: string`

          The ID of the retired External Key (`ekey_...`).

        - `region: string`

          The code of the region that retired the key.

      - `status: map[BetaGoogleManagedProjectCMEKRegionStatus]`

        Each region's status for the control, keyed by region code. A region that is not offered to your organization may have no entry, and Anthropic may add regions.

        - `BetaGoogleManagedProjectCMEKRegionNotConfigured object`

          No key is set for this region.

          - `type: "not_configured"`

            default: not_configured

          - `effective_external_key_id: string or null`

            The ID of the External Key that the region applies now (`ekey_...`). While a replacement key is `pending` or `failed`, this is the previous key. `null` when the region applies no key.

        - `BetaGoogleManagedProjectCMEKRegionPending object`

          The region is validating the configured key, or the key has passed validation and the region has not started to apply it.

          - `type: "pending"`

            default: pending

          - `effective_external_key_id: string or null`

            The ID of the External Key that the region applies now (`ekey_...`). While a replacement key is `pending` or `failed`, this is the previous key. `null` when the region applies no key.

          - `error: string or null`

            Why the latest validation attempt failed. `null` when no attempt has failed.

        - `BetaGoogleManagedProjectCMEKRegionActive object`

          The configured key passed validation, and the region applies it.

          - `type: "active"`

            default: active

          - `effective_external_key_id: string or null`

            The ID of the External Key that the region applies now (`ekey_...`). While a replacement key is `pending` or `failed`, this is the previous key. `null` when the region applies no key.

          - `error: string or null`

            Why Google Cloud KMS refused the region's latest use of the key. `null` when the region has no refusal to report. A `null` does not mean that the key works.

          - `last_checked_at: string or null`

            When the region last received a successful response from Google Cloud KMS for the key, in RFC 3339 format. `null` when it has none to report.

            format: date-time

          - `validated_at: string`

            When the status last became `active`, in RFC 3339 format.

            format: date-time

        - `BetaGoogleManagedProjectCMEKRegionFailed object`

          The region stopped retrying validation before the configured key passed. To restart validation, send the region a key again. It can be the same key.

          - `type: "failed"`

            default: failed

          - `effective_external_key_id: string or null`

            The ID of the External Key that the region applies now (`ekey_...`). While a replacement key is `pending` or `failed`, this is the previous key. `null` when the region applies no key.

          - `error: string`

            Why the region cannot use the configured key.

        - `BetaGoogleManagedProjectCMEKRegionSuspended object`

          Anthropic has withdrawn or paused its approval of customer-managed keys for this project, so the region does not apply the control.

          - `type: "suspended"`

            default: suspended

          - `effective_external_key_id: string or null`

            The ID of the External Key that the region applies now (`ekey_...`). While a replacement key is `pending` or `failed`, this is the previous key. `null` when the region applies no key.

  - `project_number: string`

    The number of the Google Cloud project that these controls belong to, in decimal.

  - `storage: BetaGoogleManagedProjectStorageControl`

    The customer-owned storage control: the Cloud Storage bucket that you set for each region. It covers the project's requests that name no user profile, and requests that name a user profile with no bucket of its own for the project.

    - `BetaGoogleManagedProjectStorageDisabled object`

      The control is off and has no buckets.

      - `type: "disabled"`

        default: disabled

      - `retired_buckets: array of BetaGoogleManagedProjectRetiredBucket`

        Buckets that a region has retired, earliest `expires_at` first.

        - `bucket_name: string`

          The bucket's Cloud Storage name.

        - `expires_at: string`

          When this entry is removed, in RFC 3339 format.

          format: date-time

        - `project_number: string`

          The number of the Google Cloud project that holds the bucket, in decimal.

        - `region: string`

          The code of the region that retired the bucket.

    - `BetaGoogleManagedProjectStorageEnabled object`

      The control is on and has a bucket for at least one region.

      - `type: "enabled"`

        default: enabled

      - `buckets: map[BetaGoogleManagedProjectStorageBucket]`

        The bucket configured for each region, keyed by region code. A region with no bucket is left out.

        - `bucket_name: string`

          The bucket's Cloud Storage name.

        - `kms_key_name: string or null`

          The resource name of the Cloud KMS key that the bucket uses by default to encrypt objects. `null` until the region has confirmed the bucket, and when the bucket has no default key.

        - `location: string or null`

          The bucket's location, as Cloud Storage reports it. `null` until the region has confirmed the bucket.

        - `project_id: string or null`

          The ID of the project that holds the bucket. `null` until the region has confirmed the bucket.

        - `project_number: string`

          The number of the Google Cloud project that holds the bucket, in decimal.

      - `retired_buckets: array of BetaGoogleManagedProjectRetiredBucket`

        Buckets that a region has retired, earliest `expires_at` first.

        - `bucket_name: string`

          The bucket's Cloud Storage name.

        - `expires_at: string`

          When this entry is removed, in RFC 3339 format.

          format: date-time

        - `project_number: string`

          The number of the Google Cloud project that holds the bucket, in decimal.

        - `region: string`

          The code of the region that retired the bucket.

      - `status: map[BetaGoogleManagedProjectStorageRegionStatus]`

        Each region's status for the control, keyed by region code. A region that is not offered to your organization may have no entry, and Anthropic may add regions.

        - `BetaGoogleManagedProjectStorageRegionNotConfigured object`

          No bucket is set for this region.

          - `type: "not_configured"`

            default: not_configured

          - `effective_bucket: BetaGoogleManagedProjectEffectiveBucket or null`

            The bucket that the region applies now. While a replacement bucket is `pending` or `failed`, this is the previous bucket. `null` when the region applies no bucket.

            - `bucket_name: string`

              The bucket's Cloud Storage name.

            - `project_number: string`

              The number of the Google Cloud project that holds the bucket, in decimal.

        - `BetaGoogleManagedProjectStorageRegionPending object`

          The region is verifying the configured bucket.

          - `type: "pending"`

            default: pending

          - `effective_bucket: BetaGoogleManagedProjectEffectiveBucket or null`

            The bucket that the region applies now. While a replacement bucket is `pending` or `failed`, this is the previous bucket. `null` when the region applies no bucket.

          - `failed_checks: array of BetaGoogleManagedProjectStorageFailedCheck`

            The checks that the latest reported verification attempt failed. Empty when none has failed.

            - `check: "bucket_settings" or "deletion_policy" or "encryption" or 8 more`

              Which check failed, such as `label_mismatch` or `grant_mismatch`. Anthropic may add values.

              - `"bucket_settings"`

              - `"deletion_policy"`

              - `"encryption"`

              - `"grant_mismatch"`

              - `"kms_key_refused"`

              - `"label_mismatch"`

              - `"lifecycle_rules"`

              - `"location_mismatch"`

              - `"probe_failed"`

              - `"project_not_verified"`

              - `"versioning"`

            - `message: string`

              What failed and, where you can fix it, what to change.

            - `role: "ingest" or "maintenance" or "media_erasure" or 2 more or null`

              For a check that concerns one of the accounts Anthropic uses to reach the bucket, the kind of access that account has, such as `ingest`. `null` for any other check. Anthropic may add values.

              - `"ingest"`

              - `"maintenance"`

              - `"media_erasure"`

              - `"read"`

              - `"verify"`

        - `BetaGoogleManagedProjectStorageRegionActive object`

          The configured bucket passed verification, and the region applies it.

          - `type: "active"`

            default: active

          - `effective_bucket: BetaGoogleManagedProjectEffectiveBucket or null`

            The bucket that the region applies now. While a replacement bucket is `pending` or `failed`, this is the previous bucket. `null` when the region applies no bucket.

          - `failed_checks: array of BetaGoogleManagedProjectStorageFailedCheck`

            The checks that the latest reported daily verification failed. Empty when it passed.

            - `check: "bucket_settings" or "deletion_policy" or "encryption" or 8 more`

              Which check failed, such as `label_mismatch` or `grant_mismatch`. Anthropic may add values.

            - `message: string`

              What failed and, where you can fix it, what to change.

            - `role: "ingest" or "maintenance" or "media_erasure" or 2 more or null`

              For a check that concerns one of the accounts Anthropic uses to reach the bucket, the kind of access that account has, such as `ingest`. `null` for any other check. Anthropic may add values.

          - `validated_at: string`

            When the status last became `active`, in RFC 3339 format.

            format: date-time

        - `BetaGoogleManagedProjectStorageRegionFailed object`

          The region stopped retrying verification before the configured bucket passed. To restart verification, send the region a bucket again. It can be the same bucket.

          - `type: "failed"`

            default: failed

          - `effective_bucket: BetaGoogleManagedProjectEffectiveBucket or null`

            The bucket that the region applies now. While a replacement bucket is `pending` or `failed`, this is the previous bucket. `null` when the region applies no bucket.

          - `failed_checks: array of BetaGoogleManagedProjectStorageFailedCheck`

            The checks that the last reported verification attempt failed.

            - `check: "bucket_settings" or "deletion_policy" or "encryption" or 8 more`

              Which check failed, such as `label_mismatch` or `grant_mismatch`. Anthropic may add values.

            - `message: string`

              What failed and, where you can fix it, what to change.

            - `role: "ingest" or "maintenance" or "media_erasure" or 2 more or null`

              For a check that concerns one of the accounts Anthropic uses to reach the bucket, the kind of access that account has, such as `ingest`. `null` for any other check. Anthropic may add values.

        - `BetaGoogleManagedProjectStorageRegionSuspended object`

          Anthropic has withdrawn or paused its approval of customer-owned storage for this project, so the region does not apply the control.

          - `type: "suspended"`

            default: suspended

          - `effective_bucket: BetaGoogleManagedProjectEffectiveBucket or null`

            The bucket that the region applies now. While a replacement bucket is `pending` or `failed`, this is the previous bucket. `null` when the region applies no bucket.

  - `updated_at: string`

    When an update last changed a control, or a region's status last changed, in RFC 3339 format. These events do not change it: a region's status changing to or from `suspended`, a change to `last_checked_at` alone, and the removal of a retired entry.

    format: date-time
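
The endpoint-to-region rules described for this object can be sketched as a lookup, which tells you which entry of `status` covers a given request. A minimal sketch, assuming you label the multi-region and global endpoints `us`, `eu`, and `global`. `region_for_endpoint` is a hypothetical helper name.

```bash
# Hypothetical helper: map a Google endpoint location to a region code.
# Assumption: multi-region and global endpoints are passed as us, eu, global.
region_for_endpoint() {
  case "$1" in
    us | us-*)       echo us ;;      # US multi-region and us-* locations
    eu | europe-*)   echo eu ;;      # EU multi-region and europe-* locations
    asia-southeast1) echo sg ;;      # the only location listed for sg
    global)          echo global ;;  # wherever Google serves the request
    *)
      echo "no known region for location: $1" >&2
      return 1
      ;;
  esac
}
```

`region_for_endpoint europe-west4` prints `eu`. The function fails on an unlisted location instead of guessing, because Anthropic may add regions.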

#### Example

```bash
# Set PROJECT_NUMBER (the numeric project number) and ANTHROPIC_API_KEY first.
curl "https://api.anthropic.com/v1/organizations/providers/google/projects/$PROJECT_NUMBER/data_controls" \
    -H 'anthropic-version: 2026-10-21' \
    -H 'anthropic-beta: google-managed-data-controls-2026-09-01' \
    -H "Authorization: Bearer $ANTHROPIC_API_KEY"
```

##### Response (200)

```json
{
  "cmek": {
    "retired_keys": [
      {
        "expires_at": "2019-12-27T18:11:19.117Z",
        "external_key_id": "ekey_01SDCCSbTxrXDpWc1phhtcfK",
        "region": "us"
      }
    ],
    "type": "disabled"
  },
  "project_number": "123456789012",
  "storage": {
    "retired_buckets": [
      {
        "bucket_name": "bucket_name",
        "expires_at": "2019-12-27T18:11:19.117Z",
        "project_number": "project_number",
        "region": "us"
      }
    ],
    "type": "disabled"
  },
  "type": "google_managed_project_data_controls",
  "updated_at": "2019-12-27T18:11:19.117Z"
}
```
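
The response has a different shape depending on whether each control is `enabled` or `disabled`, and the key or bucket a region applies can differ from the one configured. A minimal sketch that reads a response on standard input and reports both, assuming `jq` is installed. Both function names and the output format are hypothetical.

```bash
# Hypothetical helper: one line per disabled control or per region.
# Assumption: jq is installed.
summarize_data_controls() {
  jq -r '
    ("cmek", "storage") as $control
    | .[$control] as $c
    | if $c.type != "enabled" then
        # A disabled control has no status map.
        "\($control): \($c.type)"
      else
        $c.status | to_entries[]
        # The effective value is what the region applies now.
        | (.value.effective_external_key_id
           // .value.effective_bucket.bucket_name
           // "nothing") as $applied
        | "\($control) \(.key): \(.value.type), applying \($applied)"
      end
  '
}

# Hypothetical helper: list the failed bucket checks in every region.
list_failed_storage_checks() {
  jq -r '
    (.storage.status // {}) | to_entries[]
    | .key as $region
    # Only pending, active, and failed regions carry failed_checks.
    | (.value.failed_checks // [])[]
    | "\($region) \(.check) [\(.role // "no role")]: \(.message)"
  '
}
```

Piping the response above into `summarize_data_controls` prints `cmek: disabled` and `storage: disabled`. Neither function matches on a fixed list of regions or checks, so values that Anthropic adds later still appear in the output.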

### Update Google-Managed Project Data Controls

**POST** `/v1/organizations/providers/google/projects/{project_number}/data_controls`

Turn a control on or off, or change the key or bucket set for a region. Controls and regions that you leave out stay as they are.

Your organization must have proved that it owns the project. Only one organization at a time can have controls turned on for a project.

**Requires a credential that identifies a user or a service account**: an OAuth access token with the `org:admin` scope, or an organization-scoped API key that belongs to a user or service account whose organization role can update these controls. The `admin`, `owner`, and `primary_owner` roles can update them. A request made with an Admin API key gets a `403` error.
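
A minimal sketch of an update call that flags the `403` case, assuming the credential is sent as a bearer token with the same headers as the GET example, and that the body is sent as JSON. `update_data_controls` is a hypothetical helper name.

```bash
# Hypothetical helper: update_data_controls PROJECT_NUMBER JSON_BODY
update_data_controls() {
  local project_number="$1" body="$2" response http_code

  # Assumption: bearer auth and header values match the GET example.
  # -d makes the request a POST; -w appends the status code as a last line.
  response=$(curl -sS -w '\n%{http_code}' \
    "https://api.anthropic.com/v1/organizations/providers/google/projects/$project_number/data_controls" \
    -H 'content-type: application/json' \
    -H 'anthropic-version: 2026-10-21' \
    -H 'anthropic-beta: google-managed-data-controls-2026-09-01' \
    -H "Authorization: Bearer $ANTHROPIC_API_KEY" \
    -d "$body") || return 1

  http_code=$(printf '%s\n' "$response" | tail -n 1)
  printf '%s\n' "$response" | sed '$d'  # print the body without the status line

  case "$http_code" in
    2??) return 0 ;;
    403) echo 'HTTP 403: check the credential type and its role' >&2; return 1 ;;
    *)   echo "HTTP $http_code" >&2; return 1 ;;
  esac
}
```

For example, `update_data_controls "$PROJECT_NUMBER" '{"cmek":{"type":"disabled"}}'` turns off the key control and leaves storage as it is.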

#### Path parameters

- `project_number: string`

  The Google Cloud project's number, such as `123456789012`, not its project ID.

#### Headers

- `"anthropic-version": optional string`

  The version of the Claude API you want to use.

  Read more about [versioning and our version history](https://platform.claude.com/docs/en/api/versioning?sdk=http).

- `"anthropic-beta": array of AnthropicBeta`

  This endpoint is in beta: requests must send `google-managed-data-controls-2026-09-01` in this header.

  - `string`

  - `"computer-use-2024-10-22"`

  - `"computer-use-2025-01-24"`

  - `"output-128k-2025-02-19"`

  - `"mcp-client-2025-04-04"`

  - `"mcp-client-2025-11-20"`

  - `"dev-full-thinking-2025-05-14"`

  - `"interleaved-thinking-2025-05-14"`

  - `"code-execution-2025-05-22"`

  - `"context-1m-2025-08-07"`

  - `"context-management-2025-06-27"`

  - `"model-context-window-exceeded-2025-08-26"`

  - `"fast-mode-2026-02-01"`

  - `"output-300k-2026-03-24"`

  - `"user-profiles-2026-03-24"`

  - `"user-profiles-2026-08-18"`

  - `"user-profiles-2026-09-04"`

  - `"advisor-tool-2026-03-01"`

  - `"managed-agents-2026-04-01"`

  - `"dreaming-2026-04-21"`

  - `"thinking-token-count-2026-05-13"`

  - `"server-side-fallback-2026-06-01"`

  - `"server-side-fallback-2026-07-01"`

  - `"fallback-credit-2026-06-01"`

  - `"fallback-credit-2026-07-01"`

  - `"agent-memory-2026-07-22"`

  - `"mid-conversation-tool-changes-2026-07-01"`

  - `"compact-2026-01-12"`

  - `"computer-use-2025-11-24"`

  - `"mcp-tunnels-2026-06-22"`

  - `"structured-outputs-2025-11-13"`

  - `"task-budgets-2026-03-13"`

  - `"thinking-display-updates-2026-08-18"`

  - `"mid-conversation-output-config-2026-07-01"`

  - `"thinking-binding-controls-2026-08-01"`

  - `"mid-conversation-system-clear-at-2026-08-21"`

  - `"compact-2026-09-04"`

  - `"inline-tools-2026-09-15"`

  - `"mcp-client-2026-09-15"`

  - `"ce-plugins-2026-09-01"`

  - `"spend-limit-reads-2026-09-26"`

  - `"telemetry-destinations-2026-08-11"`

  - `"webhooks-2026-10-07"`

  - `"admin-user-sign-out-2026-10-08"`

  - `"message-threads-2026-08-12"`

  - `"analytics-usage-cost-2026-08-24"`

  - `"experimental-claude-tag-2026-10-21"`

  - `"admin-ip-allowlist-2026-10-22"`

  - `"ce-claude-code-managed-settings-2026-10-06"`

  - `"ce-connectors-2026-09-16"`

  - `"ce-project-tags-2026-10-09"`

  - `"efs-2026-10-01"`

  - `"google-managed-data-controls-2026-09-01"`

  - `"mcp-client-2026-11-21"`

  - `"platform-efs-attestation-2026-11-05"`

  - `"resumption-2026-10-08"`

  - `"thinking-display-titles-2026-12-01"`

  - `"user-profiles-billing-2026-10-01"`

#### Body parameters

- `cmek: optional BetaGoogleManagedProjectCMEKControlParams`

  The customer-managed encryption key control. Leave it out to keep the control as it is. Send `cmek`, `storage`, or both.

  - `BetaGoogleManagedProjectCMEKDisabledParams object`

    Turns the control off and removes every region's key.

    - `type: "disabled"`

  - `BetaGoogleManagedProjectCMEKEnabledParams object`

    Turns the control on, or changes its keys while it is on.

    - `type: "enabled"`

    - `external_key_ids: optional map[string]`

      The External Key to use in each region, keyed by region code, such as `us` or `eu`. An External Key ID (`ekey_...`) sets that region's key, `null` removes it, and a region you leave out keeps its key. While the control is on, at least one region must have a key.

- `storage: optional BetaGoogleManagedProjectStorageControlParams`

  The customer-owned storage control. Leave it out to keep the control as it is. Send `cmek`, `storage`, or both.

  - `BetaGoogleManagedProjectStorageDisabledParams object`

    Turns the control off and removes every region's bucket.

    - `type: "disabled"`

  - `BetaGoogleManagedProjectStorageEnabledParams object`

    Turns the control on, or changes its buckets while it is on.

    - `type: "enabled"`

    - `buckets: optional map[BetaGoogleManagedProjectBucketReference]`

      The bucket to use in each region, keyed by region code, such as `us` or `eu`. An object with `project_number` and `bucket_name` sets that region's bucket, `null` removes it, and a region you leave out keeps its bucket. A bucket can serve only one region. While the control is on, at least one region must have a bucket.

      - `bucket_name: string`

        The bucket's Cloud Storage name.

      - `project_number: string`

        The number of the Google Cloud project that holds the bucket, in decimal.
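
The set, remove, and keep rules above can be sketched as request bodies, plus a local preview of the resulting key map. A minimal sketch, assuming the inputs are plain identifiers that need no JSON escaping and that `jq` is installed for the preview. All function names are hypothetical, and the preview only models the documented rules.

```bash
# Hypothetical helpers. Assumption: arguments need no JSON escaping.

# Set one region's key; other regions and storage stay as they are.
cmek_set_body() {  # REGION EXTERNAL_KEY_ID
  printf '{"cmek":{"type":"enabled","external_key_ids":{"%s":"%s"}}}\n' "$1" "$2"
}

# Remove one region's key by sending null for it.
cmek_remove_body() {  # REGION
  printf '{"cmek":{"type":"enabled","external_key_ids":{"%s":null}}}\n' "$1"
}

# Set one region's bucket; other regions and cmek stay as they are.
storage_set_body() {  # REGION PROJECT_NUMBER BUCKET_NAME
  printf '{"storage":{"type":"enabled","buckets":{"%s":{"project_number":"%s","bucket_name":"%s"}}}}\n' \
    "$1" "$2" "$3"
}

# Preview external_key_ids after an update. Assumption: jq is installed.
preview_key_map() {  # CURRENT_JSON CHANGE_JSON
  jq -nc --argjson current "$1" --argjson change "$2" '
    # Changed regions override current ones; null entries are dropped.
    ($current + $change)
    | with_entries(select(.value != null))
    | if length == 0 then error("at least one region must have a key") else . end
  '
}
```

`preview_key_map '{"us":"ekey_a"}' '{"eu":"ekey_b","us":null}'` prints `{"eu":"ekey_b"}` (both IDs are placeholders). To remove the last remaining key, send `{"cmek":{"type":"disabled"}}`, because an enabled control needs a key in at least one region.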

#### Returns

- `BetaGoogleManagedProjectDataControls object`

  A Google Cloud project's encryption key and storage bucket settings for Claude on Google Cloud's Agent Platform. Your organization has one of these objects for each Google Cloud project that it has proved it owns. You can read and update it, but not create or delete it.

  Keys and buckets are set for each region. A request's region depends on the Google endpoint it is sent to:

  - `us` is the US multi-region endpoint and the regional endpoint of every location whose name starts with `us-`.

  - `eu` is the EU multi-region endpoint and the regional endpoint of every location whose name starts with `europe-`.

  - `sg` is the `asia-southeast1` regional endpoint.

  - `global` is the global endpoint, wherever Google serves the request.

  Anthropic may add regions.

  - `type: "google_managed_project_data_controls"`

    Object type. Always `google_managed_project_data_controls`.

    default: google_managed_project_data_controls

  - `cmek: BetaGoogleManagedProjectCMEKControl`

    The customer-managed encryption key control: the Google Cloud KMS key that you set for each region. It covers the project's requests that name no user profile, and requests that name a user profile with no key of its own for the project.

    - `BetaGoogleManagedProjectCMEKDisabled object`

      The control is off and has no keys.

      - `type: "disabled"`

        default: disabled

      - `retired_keys: array of BetaGoogleManagedProjectRetiredKey`

        Keys that a region has retired, earliest `expires_at` first.

        - `expires_at: string`

          When this entry is removed, in RFC 3339 format.

          format: date-time

        - `external_key_id: string`

          The ID of the retired External Key (`ekey_...`).

        - `region: string`

          The code of the region that retired the key.

    - `BetaGoogleManagedProjectCMEKEnabled object`

      The control is on and has a key for at least one region.

      - `type: "enabled"`

        default: enabled

      - `external_key_ids: map[string]`

        The ID of the External Key configured for each region (`ekey_...`), keyed by region code. A region with no key is left out.

      - `retired_keys: array of BetaGoogleManagedProjectRetiredKey`

        Keys that a region has retired, earliest `expires_at` first.

        - `expires_at: string`

          When this entry is removed, in RFC 3339 format.

          format: date-time

        - `external_key_id: string`

          The ID of the retired External Key (`ekey_...`).

        - `region: string`

          The code of the region that retired the key.

      - `status: map[BetaGoogleManagedProjectCMEKRegionStatus]`

        Each region's status for the control, keyed by region code. A region that is not offered to your organization may have no entry, and Anthropic may add regions.

        - `BetaGoogleManagedProjectCMEKRegionNotConfigured object`

          No key is set for this region.

          - `type: "not_configured"`

            default: not_configured

          - `effective_external_key_id: string or null`

            The ID of the External Key that the region applies now (`ekey_...`). While a replacement key is `pending` or `failed`, this is the previous key. `null` when the region applies no key.

        - `BetaGoogleManagedProjectCMEKRegionPending object`

          The region is validating the configured key, or the key has passed validation and the region has not started to apply it.

          - `type: "pending"`

            default: pending

          - `effective_external_key_id: string or null`

            The ID of the External Key that the region applies now (`ekey_...`). While a replacement key is `pending` or `failed`, this is the previous key. `null` when the region applies no key.

          - `error: string or null`

            Why the latest validation attempt failed. `null` when no attempt has failed.

        - `BetaGoogleManagedProjectCMEKRegionActive object`

          The configured key passed validation, and the region applies it.

          - `type: "active"`

            default: active

          - `effective_external_key_id: string or null`

            The ID of the External Key that the region applies now (`ekey_...`). While a replacement key is `pending` or `failed`, this is the previous key. `null` when the region applies no key.

          - `error: string or null`

            Why Google Cloud KMS refused the region's latest use of the key. `null` when the region has no refusal to report. A `null` does not mean that the key works.

          - `last_checked_at: string or null`

            When the region last received a successful response from Google Cloud KMS for the key, in RFC 3339 format. `null` when it has none to report.

            format: date-time

          - `validated_at: string`

            When the status last became `active`, in RFC 3339 format.

            format: date-time

        - `BetaGoogleManagedProjectCMEKRegionFailed object`

          The region stopped retrying validation before the configured key passed. To restart validation, send the region a key again. It can be the same key.

          - `type: "failed"`

            default: failed

          - `effective_external_key_id: string or null`

            The ID of the External Key that the region applies now (`ekey_...`). While a replacement key is `pending` or `failed`, this is the previous key. `null` when the region applies no key.

          - `error: string`

            Why the region cannot use the configured key.

        - `BetaGoogleManagedProjectCMEKRegionSuspended object`

          Anthropic has withdrawn or paused its approval of customer-managed keys for this project, so the region does not apply the control.

          - `type: "suspended"`

            default: suspended

          - `effective_external_key_id: string or null`

            The ID of the External Key that the region applies now (`ekey_...`). While a replacement key is `pending` or `failed`, this is the previous key. `null` when the region applies no key.

  - `project_number: string`

    The number of the Google Cloud project that these controls belong to, in decimal.

  - `storage: BetaGoogleManagedProjectStorageControl`

    The customer-owned storage control: the Cloud Storage bucket that you set for each region. It covers the project's requests that name no user profile, and requests that name a user profile with no bucket of its own for the project.

    - `BetaGoogleManagedProjectStorageDisabled object`

      The control is off and has no buckets.

      - `type: "disabled"`

        default: disabled

      - `retired_buckets: array of BetaGoogleManagedProjectRetiredBucket`

        Buckets that a region has retired, earliest `expires_at` first.

        - `bucket_name: string`

          The bucket's Cloud Storage name.

        - `expires_at: string`

          When this entry is removed, in RFC 3339 format.

          format: date-time

        - `project_number: string`

          The number of the Google Cloud project that holds the bucket, in decimal.

        - `region: string`

          The code of the region that retired the bucket.

    - `BetaGoogleManagedProjectStorageEnabled object`

      The control is on and has a bucket for at least one region.

      - `type: "enabled"`

        default: enabled

      - `buckets: map[BetaGoogleManagedProjectStorageBucket]`

        The bucket configured for each region, keyed by region code. A region with no bucket is left out.

        - `bucket_name: string`

          The bucket's Cloud Storage name.

        - `kms_key_name: string or null`

          The resource name of the Cloud KMS key that the bucket uses by default to encrypt objects. `null` until the region has confirmed the bucket, and when the bucket has no default key.

        - `location: string or null`

          The bucket's location, as Cloud Storage reports it. `null` until the region has confirmed the bucket.

        - `project_id: string or null`

          The ID of the project that holds the bucket. `null` until the region has confirmed the bucket.

        - `project_number: string`

          The number of the Google Cloud project that holds the bucket, in decimal.

      - `retired_buckets: array of BetaGoogleManagedProjectRetiredBucket`

        Buckets that a region has retired, earliest `expires_at` first.

        - `bucket_name: string`

          The bucket's Cloud Storage name.

        - `expires_at: string`

          When this entry is removed, in RFC 3339 format.

          format: date-time

        - `project_number: string`

          The number of the Google Cloud project that holds the bucket, in decimal.

        - `region: string`

          The code of the region that retired the bucket.

      - `status: map[BetaGoogleManagedProjectStorageRegionStatus]`

        Each region's status for the control, keyed by region code. A region that is not offered to your organization may have no entry, and Anthropic may add regions.

        - `BetaGoogleManagedProjectStorageRegionNotConfigured object`

          No bucket is set for this region.

          - `type: "not_configured"`

            default: not_configured

          - `effective_bucket: BetaGoogleManagedProjectEffectiveBucket or null`

            The bucket that the region applies now. While a replacement bucket is `pending` or `failed`, this is the previous bucket. `null` when the region applies no bucket.

            - `bucket_name: string`

              The bucket's Cloud Storage name.

            - `project_number: string`

              The number of the Google Cloud project that holds the bucket, in decimal.

        - `BetaGoogleManagedProjectStorageRegionPending object`

          The region is verifying the configured bucket.

          - `type: "pending"`

            default: pending

          - `effective_bucket: BetaGoogleManagedProjectEffectiveBucket or null`

            The bucket that the region applies now. While a replacement bucket is `pending` or `failed`, this is the previous bucket. `null` when the region applies no bucket.

          - `failed_checks: array of BetaGoogleManagedProjectStorageFailedCheck`

            The checks that the latest reported verification attempt failed. Empty when none has failed.

            - `check: "bucket_settings" or "deletion_policy" or "encryption" or 8 more`

              Which check failed, such as `label_mismatch` or `grant_mismatch`. Anthropic may add values.

              - `"bucket_settings"`

              - `"deletion_policy"`

              - `"encryption"`

              - `"grant_mismatch"`

              - `"kms_key_refused"`

              - `"label_mismatch"`

              - `"lifecycle_rules"`

              - `"location_mismatch"`

              - `"probe_failed"`

              - `"project_not_verified"`

              - `"versioning"`

            - `message: string`

              What failed and, where you can fix it, what to change.

            - `role: "ingest" or "maintenance" or "media_erasure" or 2 more or null`

              For a check that concerns one of the accounts Anthropic uses to reach the bucket, the kind of access that account has, such as `ingest`. `null` for any other check. Anthropic may add values.

              - `"ingest"`

              - `"maintenance"`

              - `"media_erasure"`

              - `"read"`

              - `"verify"`

        - `BetaGoogleManagedProjectStorageRegionActive object`

          The configured bucket passed verification, and the region applies it.

          - `type: "active"`

            default: active

          - `effective_bucket: BetaGoogleManagedProjectEffectiveBucket or null`

            The bucket that the region applies now. While a replacement bucket is `pending` or `failed`, this is the previous bucket. `null` when the region applies no bucket.

          - `failed_checks: array of BetaGoogleManagedProjectStorageFailedCheck`

            The checks that the latest reported daily verification failed. Empty when it passed.

            - `check: "bucket_settings" or "deletion_policy" or "encryption" or 8 more`

              Which check failed, such as `label_mismatch` or `grant_mismatch`. Anthropic may add values.

            - `message: string`

              What failed and, where you can fix it, what to change.

            - `role: "ingest" or "maintenance" or "media_erasure" or 2 more or null`

              For a check that concerns one of the accounts Anthropic uses to reach the bucket, the kind of access that account has, such as `ingest`. `null` for any other check. Anthropic may add values.

          - `validated_at: string`

            When the status last became `active`, in RFC 3339 format.

            format: date-time

        - `BetaGoogleManagedProjectStorageRegionFailed object`

          The region stopped retrying verification before the configured bucket passed. To restart verification, send a bucket for the region again; it can be the same bucket.

          - `type: "failed"`

            default: failed

          - `effective_bucket: BetaGoogleManagedProjectEffectiveBucket or null`

            The bucket that the region applies now. While a replacement bucket is `pending` or `failed`, this is the previous bucket. `null` when the region applies no bucket.

          - `failed_checks: array of BetaGoogleManagedProjectStorageFailedCheck`

            The checks that the last reported verification attempt failed.

            - `check: "bucket_settings" or "deletion_policy" or "encryption" or 8 more`

              Which check failed, such as `label_mismatch` or `grant_mismatch`. Anthropic may add values.

            - `message: string`

              What failed and, where you can fix it, what to change.

            - `role: "ingest" or "maintenance" or "media_erasure" or 2 more or null`

              For a check that concerns one of the accounts Anthropic uses to reach the bucket, the kind of access that account has, such as `ingest`. `null` for any other check. Anthropic may add values.

        - `BetaGoogleManagedProjectStorageRegionSuspended object`

          Anthropic has withdrawn or paused its approval of customer-owned storage for this project, so the region does not apply the control.

          - `type: "suspended"`

            default: suspended

          - `effective_bucket: BetaGoogleManagedProjectEffectiveBucket or null`

            The bucket that the region applies now. While a replacement bucket is `pending` or `failed`, this is the previous bucket. `null` when the region applies no bucket.

  - `updated_at: string`

    When an update last changed a control, or a region's status last changed, in RFC 3339 format. These do not count: a region entering or leaving `suspended`, a change to `last_checked_at` alone, and the removal of a retired entry.

    format: date-time
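
The storage fields above can be read roughly as follows. This is a minimal sketch, assuming `jq` is installed; the function names and the summary wording are hypothetical and not part of the API. It shows that the bucket a region applies comes from `effective_bucket` rather than `buckets`, and that `failed_checks` can be non-empty even on an `active` region.

```bash
# Hypothetical helper: describe one region's storage status.
# $1 is the status `type`; $2 is `effective_bucket.bucket_name`,
# or empty when `effective_bucket` is null.
storage_region_summary() {
  local status_type="$1" effective="${2:-none}"
  case "$status_type" in
    not_configured) echo "no bucket set; applying: $effective" ;;
    pending)        echo "verifying; applying: $effective" ;;
    active)         echo "verified; applying: $effective" ;;
    failed)         echo "verification stopped, send a bucket again; applying: $effective" ;;
    suspended)      echo "approval withdrawn or paused; applying: $effective" ;;
    # Defensive fallback (an assumption) for a type not listed on this page.
    *)              echo "unrecognized status $status_type; applying: $effective" ;;
  esac
}

# Hypothetical helper (assumes jq): read a response on stdin, print one line per region.
# A disabled control has no `status`, so it prints nothing.
summarize_storage() {
  jq -r '(.storage.status // {}) | to_entries[]
    | [.key, .value.type, (.value.effective_bucket.bucket_name // "")] | @tsv' |
    while IFS="$(printf '\t')" read -r region status_type effective; do
      echo "$region: $(storage_region_summary "$status_type" "$effective")"
    done
}

# Hypothetical helper (assumes jq): read a response on stdin and print each failed
# check as tab-separated region, check, role ("-" when null), and message.
list_failed_checks() {
  jq -r '(.storage.status // {}) | to_entries[] | .key as $region
    | .value.failed_checks[]?
    | [$region, .check, (.role // "-"), .message] | @tsv'
}
```

With a response saved to a hypothetical `response.json`, run `summarize_storage < response.json` or `list_failed_checks < response.json`. The sketch prints `check` and `role` as given instead of matching them against a fixed list, because Anthropic may add values.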

#### Errors

Any method can also return the general [HTTP errors](https://platform.claude.com/docs/en/api/errors?sdk=http).

Each code below is the value of `error.details.error_code` in the response body.

- `cmek_not_approved` (HTTP status 400)

  Anthropic has not approved customer-managed encryption keys for the organization, project or user profile this request applies to, or has paused or withdrawn its approval. If you did not expect this, contact Anthropic.

- `external_key_not_found` (HTTP status 400)

  The organization has no active External Key with this ID. The message names the field.

- `external_key_provider_mismatch` (HTTP status 400)

  The External Key is held by a key management service that this endpoint does not accept. The message names the field and the service that the endpoint accepts.

- `gcp_project_not_verified` (HTTP status 400)

  The organization has not proved that it owns the Google Cloud project that holds the key or bucket. The message names the field.

- `key_profile_mismatch` (HTTP status 400)

  After this request, the External Key and the Workspace would not have the same user profile. A key and its Workspace must have the same user profile, or both must have none.

- `organization_not_eligible` (HTTP status 400)

  The feature isn't offered to this organization. The error's `message` names the kind of organization or, when it names none, says to contact your Anthropic account team.

- `region_not_supported` (HTTP status 400)

  The request names a region code that the control does not accept from this organization. The message names the field.

- `storage_not_approved` (HTTP status 400)

  Anthropic has not approved keeping data in a customer-owned storage bucket for the organization, project or user profile this request applies to, or has paused or withdrawn its approval. If you did not expect this, contact Anthropic.

- `sandbox_egress_restricted` (HTTP status 403)

  The request came from a Claude sandbox with restricted network access, and such a sandbox is not allowed to make this request. Send it from outside the sandbox, or from a sandbox with unrestricted network access.

- `gcp_project_controlled_by_another_organization` (HTTP status 409)

  Another organization has data controls turned on for this Google Cloud project, or turned them off recently. The message says how long to wait.

- `storage_in_use` (HTTP status 409)

  The bucket is already in use, or was in use recently. Name a different bucket.

- `authorization_check_unavailable` (HTTP status 503)

  One of the organization's approvals from Anthropic could not be read at the time of the request, so nothing was done. Retry the request, waiting for the `Retry-After` delay first if the response gives one.
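
One way to act on these codes is sketched here. The function names, the action labels, the grouping of codes, and the 5-second fallback delay are assumptions for illustration, not API behavior. The error's `message` remains the place to look for specifics such as the field name or how long to wait.

```bash
# Hypothetical helper: map `error.details.error_code` to a next step.
# The labels and the grouping are assumptions based on the descriptions on this page.
next_step() {
  case "$1" in
    authorization_check_unavailable)
      echo retry ;;
    gcp_project_controlled_by_another_organization)
      echo wait ;;
    cmek_not_approved | storage_not_approved | organization_not_eligible)
      echo check_eligibility ;;
    gcp_project_not_verified)
      echo prove_ownership ;;
    external_key_not_found | external_key_provider_mismatch | key_profile_mismatch | \
      region_not_supported | storage_in_use)
      echo fix_request ;;
    sandbox_egress_restricted)
      echo change_network ;;
    *)
      echo see_general_errors ;;
  esac
}

# Hypothetical helper: read response headers on stdin and print seconds to wait.
# Only the integer form of Retry-After is parsed; a missing header or an
# HTTP date falls back to an assumed 5 seconds.
retry_delay() {
  local value
  value=$(tr -d '\r' | awk 'tolower($1) == "retry-after:" { print $2 }')
  case "$value" in
    '' | *[!0-9]*) echo 5 ;;
    *) echo "$value" ;;
  esac
}
```

To use these, save the headers and body with curl's `-D headers.txt -o body.json` (hypothetical file names), read the code with `jq -r '.error.details.error_code // empty' body.json`, and run `sleep "$(retry_delay < headers.txt)"` before a retry.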

#### Example

```bash
curl "https://api.anthropic.com/v1/organizations/providers/google/projects/$PROJECT_NUMBER/data_controls" \
    -H 'Content-Type: application/json' \
    -H 'anthropic-version: 2026-10-21' \
    -H 'anthropic-beta: google-managed-data-controls-2026-09-01' \
    -H "Authorization: Bearer $ANTHROPIC_API_KEY" \
    -d '{}'
```

##### Response (200)

```json
{
  "cmek": {
    "retired_keys": [
      {
        "expires_at": "2019-12-27T18:11:19.117Z",
        "external_key_id": "ekey_01SDCCSbTxrXDpWc1phhtcfK",
        "region": "us"
      }
    ],
    "type": "disabled"
  },
  "project_number": "123456789012",
  "storage": {
    "retired_buckets": [
      {
        "bucket_name": "bucket_name",
        "expires_at": "2019-12-27T18:11:19.117Z",
        "project_number": "project_number",
        "region": "us"
      }
    ],
    "type": "disabled"
  },
  "type": "google_managed_project_data_controls",
  "updated_at": "2019-12-27T18:11:19.117Z"
}
```
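
In this sample both controls are `disabled`, yet each still lists a retired entry. A minimal sketch for collecting those entries follows, assuming `jq` is installed; the function name and the output layout are hypothetical.

```bash
# Hypothetical helper (assumes jq): read a response on stdin and print each retired
# key or bucket as tab-separated kind, region, identifier, and `expires_at`.
# The `?` skips a control whose list is absent instead of failing.
list_retired() {
  jq -r '
    (.cmek.retired_keys[]? | ["key", .region, .external_key_id, .expires_at]),
    (.storage.retired_buckets[]? | ["bucket", .region, .bucket_name, .expires_at])
    | @tsv'
}
```

With the response saved to a hypothetical `response.json`, `list_retired < response.json` prints the keys first and then the buckets, each in the order the response gives them.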