---
title: Projects
url: https://platform.claude.com/docs/en/api/beta/organization/analytics/apps/chat/projects
---

# Projects

## Get Chat Project Usage

**GET** `/v1/organizations/analytics/apps/chat/projects`

Get per-project activity for a given day or date range, with cursor-based pagination.

Returns activity metrics for each project in the organization, sorted by
project ID. Use `group_by[]` to break projects out per member or per RBAC
group, and `filter[]` to scope results; the parameter descriptions list the
supported dimensions. Available to organizations on a Claude Enterprise
plan. Requires an API key with the `read:analytics` scope.
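
As a minimal sketch, a per-member breakdown for one day might be requested as follows. The function name `project_usage_by_member` is hypothetical. The URL and headers come from this page's example request, and `ANTHROPIC_API_KEY` is assumed to hold a key with the `read:analytics` scope.

```bash
#!/usr/bin/env bash
# Hypothetical helper: fetch one UTC day (YYYY-MM-DD) of project activity,
# broken out per member. Assumes ANTHROPIC_API_KEY has read:analytics.
project_usage_by_member() {
  # --get appends the --data-urlencode pairs to the URL as a query string.
  curl --silent --show-error --get \
    https://api.anthropic.com/v1/organizations/analytics/apps/chat/projects \
    -H 'anthropic-version: 2026-10-21' \
    -H "Authorization: Bearer $ANTHROPIC_API_KEY" \
    --data-urlencode "date=$1" \
    --data-urlencode 'group_by[]=user_id'
}
```

For example, `project_usage_by_member 2026-03-02` requests the first page for that day. Passing `group_by[]` through `--data-urlencode` keeps the square brackets out of the URL argument, where older curl versions would otherwise parse them as a glob pattern unless `--globoff` is set.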

### Query parameters

- `date: optional string`

  UTC date in YYYY-MM-DD format. The day to get project activity for. Data is typically available with a 1-day lag (varies by query; the error for a too-recent date names the latest available day) and may be revised by a few percent over the following days. No earlier than 2026-01-01.

  format: date

- `ending_date: optional string`

  UTC date in YYYY-MM-DD format. End of the date range (exclusive); only valid with `starting_date`. Data is typically available with a 1-day lag (varies by query; the error for a too-recent date names the latest available day), so this can be at most today. Defaults to today when omitted; the default is resolved once, when the first page is served, and reused for the rest of the pagination sequence. At most 366 days after `starting_date`.

  format: date

- `"filter[]": optional array of string`

  Filters as `dimension:value`, e.g. `filter[]=rbac_group_id:{id}`. Repeat the parameter to combine filters: values within the same dimension are combined with OR, and different dimensions are combined with AND. Supported dimensions on this endpoint: `project_id`, `rbac_group_id`, `user_id`. An unsupported dimension returns 400. At most 100 entries.

  Value forms: `project_id` takes a tagged project id (`claude_proj_...`). `rbac_group_id` takes the tagged id (`rbac_group_...`, as emitted in responses and by the spend-limits API) or a bare group UUID, and matches users who held the group at any point during each covered UTC day (time-of-usage attribution). `user_id` takes a tagged user id (`user_...`), as emitted in responses.

  maxItems: 100

- `"group_by[]": optional array of BetaAnalyticsProjectGroupBy`

  Dimensions to break results out by (e.g. `group_by[]=user_id`). Supported on this endpoint: `rbac_group_id`, `user_id`. Grouped rows carry the requested dimension values as additional fields and paginate like ungrouped responses via `next_page`; an unsupported dimension returns 400. `rbac_group_id` attributes a user to every group they held at any point during each covered UTC day, so grouped rows are not an exclusive partition and can sum above org-level totals. At most 100 entries.

  maxItems: 100

  - `"rbac_group_id"`

  - `"user_id"`

- `limit: optional number`

  Number of results per page (1-1000, default 100).

  minimum: 1, maximum: 1000

- `order: optional BetaAnalyticsOrder`

  Sort direction: `asc` or `desc`. Applies to `order_by`, or to the endpoint's default sort field when `order_by` is omitted. Defaults to `asc` for the endpoint's sort column and to `desc` when `order_by` names a metric (a top-N ranking); this endpoint supports only `project_id` as a sort field, so the default here is `asc`.

  - `"asc"`

  - `"desc"`

- `order_by: optional string`

  Sort field. Supported on this endpoint: `project_id`, which is also the default. An unsupported value returns 400. If the request also has `group_by[]` or a filter on `rbac_group_id` or `user_id`, sending `order_by` (or `order` without `order_by`) returns 400.

- `page: optional string`

  Opaque cursor from a previous response's `next_page` field.

- `starting_date: optional string`

  UTC date in YYYY-MM-DD format. Start of a date range (inclusive). Use either `date` or `starting_date`, not both. Data is typically available with a 1-day lag (varies by query; the error for a too-recent date names the latest available day) and may be revised by a few percent over the following days. No earlier than 2026-01-01.

  Enables rollup mode: one row per entity, aggregated over the whole range. Addable counters are summed across days. A distinct count is never summed where summing could double-count; its range value is instead recomputed exactly over the window, approximated with typical error under 2%, or null. For the creation-event counts, whose per-day values cannot overlap, the range value is a per-day sum that is itself exact. Each field's own description says which applies.

  format: date
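
The date-range and filter rules can be combined as in the sketch below, which rolls up one project's activity for any of several users. The function name `project_rollup` is hypothetical, and `ANTHROPIC_API_KEY` is assumed to hold a key with the `read:analytics` scope.

```bash
#!/usr/bin/env bash
# Hypothetical helper: project_rollup START END PROJECT_ID USER_ID...
# START is inclusive and END is exclusive (UTC dates, YYYY-MM-DD).
project_rollup() {
  local start="$1" end="$2" project="$3" user
  shift 3

  # Replace each remaining user id with a repeated filter[] argument.
  # Repeats within the user_id dimension are combined with OR.
  for user in "$@"; do
    set -- "$@" --data-urlencode "filter[]=user_id:$user"
    shift
  done

  # The project_id filter is a different dimension, so it is combined with AND.
  # order and order_by are omitted: with a user_id filter they return 400.
  curl --silent --show-error --get \
    https://api.anthropic.com/v1/organizations/analytics/apps/chat/projects \
    -H 'anthropic-version: 2026-10-21' \
    -H "Authorization: Bearer $ANTHROPIC_API_KEY" \
    --data-urlencode "starting_date=$start" \
    --data-urlencode "ending_date=$end" \
    --data-urlencode "filter[]=project_id:$project" \
    "$@"
}
```

With placeholder ids, `project_rollup 2026-03-01 2026-04-01 claude_proj_example user_a user_b` covers all of March 2026, because `ending_date` is exclusive, and matches that project AND (`user_a` OR `user_b`).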

### Headers

- `"anthropic-version": optional string`

  The version of the Claude API you want to use.

  Read more about [versioning and our version history](https://platform.claude.com/docs/en/api/versioning?sdk=http).

### Returns

- `data: array of BetaAnalyticsProjectActivity`

  - `created_at: string or null`

    Project creation timestamp in RFC 3339 format. Null if the project was deleted before attribution was recorded.

    format: date-time

  - `created_by: BetaAnalyticsUser or null`

    User who created the project. Null if the project was deleted before attribution was recorded, or if the creator's account no longer exists.

    - `type: "user"`

      Object type. Always `user`.

      default: user

    - `id: string`

      Tagged user identifier (e.g. `user_...`).

    - `email_address: string`

      Email address of the user.

  - `distinct_conversation_count: number or null`

    Number of distinct conversations in the project. Null on aggregated rows where a distinct count cannot be computed.

  - `distinct_user_count: number`

    Number of distinct users who used the project on the requested day or, in date-range mode, over the requested window. The range value is recomputed as an exact distinct count over the window, never a sum of per-day values.

  - `message_count: number`

    Number of messages sent in the project on the requested day or, in date-range mode, summed across the days in the requested window.

  - `project_id: string`

    Tagged project identifier (e.g. `claude_proj_...`).

  - `project_name: string`

    Name of the project.

  - `rbac_group_id: optional string or null`

    Tagged RBAC group identifier (`rbac_group_...`), matching the spend-limits API spelling. Present only when the request grouped by `rbac_group_id`.

  - `rbac_group_name: optional string or null`

    Resolved RBAC group display name, alongside `rbac_group_id` when name resolution is available. Null if the group has been deleted or its name could not be resolved; `rbac_group_id` remains the stable key.

  - `user_id: optional string or null`

    Tagged user identifier (e.g. `user_...`). Present only when the request grouped by `user_id`.

- `next_page: string or null`

  Opaque cursor for the next page, or null if there are no more results.
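
One way to walk every page is to pass each response's `next_page` back as `page` until it is null. The sketch below uses a hypothetical function name, `fetch_all_pages`, resends the original query parameters with each cursor, and reads the cursor with `jq`.

```bash
#!/usr/bin/env bash
# Hypothetical helper: print every response page for one UTC day.
fetch_all_pages() {
  local day="$1" page="" body
  while :; do
    # Resend the original parameters alongside the cursor.
    set -- --data-urlencode "date=$day" --data-urlencode 'limit=1000'
    if [ -n "$page" ]; then
      set -- "$@" --data-urlencode "page=$page"
    fi

    # --fail makes curl exit non-zero on HTTP errors, which stops the loop.
    body=$(curl --silent --show-error --fail --get \
      https://api.anthropic.com/v1/organizations/analytics/apps/chat/projects \
      -H 'anthropic-version: 2026-10-21' \
      -H "Authorization: Bearer $ANTHROPIC_API_KEY" \
      "$@") || return 1
    printf '%s\n' "$body"

    # A null next_page prints nothing, so page ends up empty.
    page=$(printf '%s\n' "$body" |
      jq -r '.next_page // empty')
    [ -n "$page" ] || break
  done
}
```

The cursor is opaque, so the loop sends it back unchanged.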

### Example

```bash
curl https://api.anthropic.com/v1/organizations/analytics/apps/chat/projects \
    -H 'anthropic-version: 2026-10-21' \
    -H "Authorization: Bearer $ANTHROPIC_API_KEY"
```

#### Response (200)

```json
{
  "data": [
    {
      "created_at": "2019-12-27T18:11:19.117Z",
      "created_by": {
        "id": "id",
        "email_address": "email_address",
        "type": "user"
      },
      "distinct_conversation_count": 0,
      "distinct_user_count": 0,
      "message_count": 0,
      "project_id": "project_id",
      "project_name": "project_name",
      "rbac_group_id": "rbac_group_id",
      "rbac_group_name": "rbac_group_name",
      "user_id": "user_id"
    }
  ],
  "next_page": "next_page"
}
```
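
Some values in this response should not be added up on the client: `distinct_user_count` across days, and rows grouped by `rbac_group_id`. The sketch below illustrates why with small made-up records; the users, groups, and counts are hypothetical and are not API output.

```bash
#!/usr/bin/env bash
# Hypothetical (day, user) records: user_b is active on both days.
daily_users='2026-03-01 user_a
2026-03-01 user_b
2026-03-02 user_b
2026-03-02 user_c'

# Adding the per-day distinct counts counts user_b twice.
summed=$(printf '%s\n' "$daily_users" | sort -u | awk 'END { print NR }')
# Counting distinct users over the whole window counts user_b once.
distinct=$(printf '%s\n' "$daily_users" | awk '{ print $2 }' | sort -u | awk 'END { print NR }')
echo "users: summed=$summed distinct=$distinct"  # users: summed=4 distinct=3

# Hypothetical (group, user, messages) records: user_a held both groups that day.
group_rows='group_x user_a 10
group_y user_a 10
group_y user_b 5'

# Adding across groups attributes user_a's messages to each group.
grouped=$(printf '%s\n' "$group_rows" | awk '{ s += $3 } END { print s }')
# Counting each user once gives the ungrouped total.
total=$(printf '%s\n' "$group_rows" | awk '!seen[$2]++ { s += $3 } END { print s }')
echo "messages: grouped=$grouped total=$total"  # messages: grouped=25 total=15
```

For range-level distinct users, request the window with `starting_date` rather than adding daily results. For totals, omit `group_by[]=rbac_group_id` rather than adding group rows.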