---
title: Projects
url: https://platform.claude.com/docs/en/api/beta/organization/analytics/projects
---

# Projects

## Get Project Usage

**GET** `/v1/organizations/analytics/projects`

Get per-project activity for a given day or date range, with cursor-based pagination.

Returns activity metrics for each project in the new projects experience,
sorted by project ID by default. Classic projects are reported by
`/apps/chat/projects` instead. Use `group_by[]` to break projects out per
member or per RBAC group, and `filter[]` to scope results; the parameter
descriptions list the supported dimensions. Available to organizations on
a Claude Enterprise plan. Requires an API key with the `read:analytics`
scope.
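
A minimal sketch of combining `group_by[]` and `filter[]`: one day of activity, broken out per member and scoped to a single RBAC group. The function name `project_usage_by_member` and its arguments are hypothetical; the URL, headers, and parameter names come from this page.

```bash
# Hypothetical helper. $1 = UTC date (YYYY-MM-DD), $2 = RBAC group id.
# Assumes ANTHROPIC_API_KEY holds a key with the read:analytics scope.
project_usage_by_member() {
  # -G appends the --data-urlencode pairs to the URL and sends a GET request.
  curl -sS -G https://api.anthropic.com/v1/organizations/analytics/projects \
    -H 'anthropic-version: 2026-10-21' \
    -H "Authorization: Bearer $ANTHROPIC_API_KEY" \
    --data-urlencode "date=$1" \
    --data-urlencode 'group_by[]=user_id' \
    --data-urlencode "filter[]=rbac_group_id:$2"
}
```

For example, `project_usage_by_member 2026-03-02 "$GROUP_ID"`, where `GROUP_ID` is a placeholder for one of your `rbac_group_...` ids. Passing the parameters through `--data-urlencode` keeps the `[]` out of curl's URL globbing and percent-encodes the values.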

### Query parameters

- `date: optional string`

  UTC date in YYYY-MM-DD format. The day to get project activity for. Data is typically available with a 1-day lag (varies by query; the error for a too-recent date names the latest available day) and may be revised by a few percent over the following days. No earlier than 2026-01-01.

  format: date

- `ending_date: optional string`

  UTC date in YYYY-MM-DD format. End of the date range (exclusive); only valid with `starting_date`. Data is typically available with a 1-day lag (varies by query; the error for a too-recent date names the latest available day), so this can be at most today. Defaults to today when omitted; the default is resolved once when the first page is served and reused for the rest of the pagination sequence. At most 366 days after `starting_date`.

  format: date

- `"filter[]": optional array of string`

  Filters as `dimension:value`, e.g. `filter[]=rbac_group_id:{id}`. Repeat the parameter to combine filters: values within one dimension are combined with OR, and different dimensions are combined with AND. Supported dimensions on this endpoint: `project_id`, `rbac_group_id`, `user_id`. Value forms: `project_id` takes a tagged project id (`chan_...`); `rbac_group_id` takes the tagged id (`rbac_group_...`, as emitted in responses and by the spend-limits API) or a bare group UUID, and matches users who held the group at any point during each covered UTC day (time-of-usage attribution); `user_id` takes a tagged user id (`user_...`), as emitted in responses. An unsupported dimension returns 400. At most 100 entries.

  maxItems: 100

- `"group_by[]": optional array of BetaAnalyticsSessionProjectGroupBy`

  Dimensions to break results out by (e.g. `group_by[]=user_id`). Supported on this endpoint: `rbac_group_id`, `user_id`. Grouped rows carry the requested dimension values as additional fields and paginate like ungrouped responses via `next_page`; an unsupported dimension returns 400. `rbac_group_id` attributes a user to every group they held at any point during each covered UTC day, so grouped rows are not an exclusive partition and can sum above org-level totals. At most 100 entries.

  maxItems: 100

  - `"rbac_group_id"`

  - `"user_id"`

- `limit: optional number`

  Number of results per page (1-1000, default 100).

  minimum: 1, maximum: 1000

- `order: optional BetaAnalyticsOrder`

  Sort direction: `asc` or `desc`. Defaults to `asc` for the endpoint's sort column and to `desc` when `order_by` names a metric (a top-N ranking). Applies to `order_by`, or to the endpoint's default sort field when `order_by` is omitted.

  - `"asc"`

  - `"desc"`

- `order_by: optional string`

  Sort field. Supported on this endpoint: `project_id`, `attributed_list_price`, `estimated_overage_spend`. An unsupported value returns 400. The default is `project_id`. Explicitly sending `order_by=project_id`, or sending `order` without `order_by`, returns 400 if the request also has `group_by[]` or a filter on `rbac_group_id` or `user_id`. `attributed_list_price` and `estimated_overage_spend` can be used only with `starting_date`.

- `page: optional string`

  Opaque cursor from a previous response's `next_page` field.

- `starting_date: optional string`

  UTC date in YYYY-MM-DD format. Start of a date range (inclusive). Enables rollup mode: one row per entity, aggregated over the whole range. Addable counters are summed across days. A distinct count is never summed where summing could double-count; its range value is recomputed exactly over the window, approximate (typical error under 2%), null, or, for the creation-event counts (whose per-day values cannot overlap), a per-day sum that is itself exact. Each field's own description says which applies. Use either `date` or `starting_date`, not both. Data is typically available with a 1-day lag (varies by query; the error for a too-recent date names the latest available day) and may be revised by a few percent over the following days. No earlier than 2026-01-01.

  format: date
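
The range and sorting rules above can be sketched as a top-N query in rollup mode, with a few of the documented limits checked client-side before the request is sent. The function name `top_projects`, its arguments, and its exit code are hypothetical. The sketch assumes GNU `date`.

```bash
# Hypothetical helper: rank projects by a spend metric over [start, end).
# $1 = metric, $2 = starting_date, $3 = ending_date, $4 = row count (default 10).
top_projects() {
  metric=$1 start=$2 end=$3 count=${4:-10}

  # Only these two order_by values name a metric.
  case $metric in
    attributed_list_price|estimated_overage_spend) ;;
    *) echo "unsupported metric: $metric" >&2; return 2 ;;
  esac

  # Assumes GNU date for -d; all values are UTC midnight, in epoch seconds.
  start_s=$(date -u -d "$start" +%s) || return 2
  end_s=$(date -u -d "$end" +%s) || return 2
  floor_s=$(date -u -d 2026-01-01 +%s)
  days=$(( (end_s - start_s) / 86400 ))

  if [ "$start_s" -lt "$floor_s" ]; then
    echo 'starting_date must be 2026-01-01 or later' >&2; return 2
  fi
  # ending_date is at most 366 days after starting_date.
  if [ "$days" -gt 366 ]; then
    echo 'ending_date must be at most 366 days after starting_date' >&2; return 2
  fi

  # order is omitted: it defaults to desc when order_by names a metric.
  curl -sS -G https://api.anthropic.com/v1/organizations/analytics/projects \
    -H 'anthropic-version: 2026-10-21' \
    -H "Authorization: Bearer $ANTHROPIC_API_KEY" \
    --data-urlencode "starting_date=$start" \
    --data-urlencode "ending_date=$end" \
    --data-urlencode "order_by=$metric" \
    --data-urlencode "limit=$count"
}
```

Because `ending_date` is exclusive, `top_projects estimated_overage_spend 2026-03-01 2026-04-01` covers March 1 through March 31.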

### Headers

- `"anthropic-version": optional string`

  The version of the Claude API you want to use.

  Read more about [versioning and our version history](https://platform.claude.com/docs/en/api/versioning?sdk=http).

### Returns

- `data: array of BetaAnalyticsSessionProjectActivity`

  - `attributed_list_price: string or null`

    List-price (rate-card) value of the requests that sessions made in this project, as a decimal string in the minor unit of `currency`. The value is undiscounted and does not reconcile to billed spend. Null under the same conditions as `estimated_overage_spend`.

  - `created_at: string or null`

    Project creation timestamp in RFC 3339 format. Null if no creation was recorded.

    format: date-time

  - `created_by: BetaAnalyticsProjectCreatorActor or null`

    User who created the project. Null if no creation was recorded, or if the creator's account no longer exists.

    - `type: "user_actor"`

      Actor type. Always `user_actor`.

      default: user_actor

    - `email_address: string`

      Email address of the user.

    - `user_id: string`

      Tagged user identifier (e.g. `user_...`).

  - `currency: string or null`

    Currency for this row's monetary fields (`estimated_overage_spend` and `attributed_list_price`), as an uppercase ISO-4217 code. Always "USD" when either amount is populated; null whenever both amounts are null.

  - `distinct_session_count: number or null`

    Number of sessions (the project chat or a thread) that made at least one request to Claude. A failed or cancelled request counts only if its list price is above zero. Null on aggregated rows where a distinct count cannot be computed.

  - `distinct_user_count: number`

    Number of distinct users with activity in the project on the requested day or, in date-range mode, over the requested window. The range value is recomputed as an exact distinct count over the window, never a sum of per-day values. A user has activity if they sent a message, or if a session or routine they started made a request to Claude. A failed or cancelled request counts only if its list price is above zero.

  - `estimated_overage_spend: string or null`

    Estimated overage spend attributed to this project, as a decimal string in the minor unit of `currency` (cents for USD). Each member's daily post-discount, pre-credit metered overage spend on each product these sessions billed under is allocated across that member's projects, in proportion to the list price of the requests their sessions made in each. Usage outside a project is not represented. This is an estimate, not a billing number. Null when spend reporting is not enabled for this organization or spend data is temporarily unavailable. Date-range rollup mode returns the window's sum.

  - `message_count: number`

    Number of messages users sent in the project on the requested day.

  - `project_id: string`

    Tagged project identifier (e.g. `chan_...`).

  - `project_name: string or null`

    Name a member gave the project. Null when there is no name to show: the project has no name, is private, is deleted, or cannot be resolved.

  - `project_status: BetaAnalyticsSessionProjectStatus or null`

    State of the project now, not on the requested day. `active` or `archived`, or null when the project is deleted or cannot be resolved. More values may be added.

    - `"active"`

    - `"archived"`

  - `product: optional string or null`

    Product the project's usage bills under for its whole life, set when the project is created: `claude_code` or `chat_cowork_unified` (Chat and Cowork unified). Omitted when the product is not known. More values may be added. Not a `group_by[]` or `filter[]` dimension here.

  - `rbac_group_id: optional string or null`

    Tagged RBAC group identifier (`rbac_group_...`), matching the spend-limits API spelling. Present only when the request grouped by `rbac_group_id`.

  - `rbac_group_name: optional string or null`

    Resolved RBAC group display name, alongside `rbac_group_id` when name resolution is available. Null if the group has been deleted or its name could not be resolved; `rbac_group_id` remains the stable key.

  - `user_id: optional string or null`

    Tagged user identifier (e.g. `user_...`). Present only when the request grouped by `user_id`.

- `next_page: string or null`

  Opaque cursor for the next page, or null if there are no more results.
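
One possible reading of the `estimated_overage_spend` allocation, written as a formula. All symbols are introduced here for illustration: $S_{m,q,d}$ is member $m$'s post-discount, pre-credit metered overage spend on product $q$ on day $d$, and $L_{m,q,d,p}$ is the list price of the requests that member's sessions made in project $p$ on that product and day. The denominator runs over the member's projects $p'$; usage outside a project is not represented.

$$
E_p = \sum_{d} \sum_{m} \sum_{q} S_{m,q,d} \cdot \frac{L_{m,q,d,p}}{\sum_{p'} L_{m,q,d,p'}}
$$

With hypothetical numbers for one member, product, and day: if $S = 900$ cents and the member's list price is 200 in project A and 100 in project B, then A receives $900 \cdot 200/300 = 600$ cents and B receives $900 \cdot 100/300 = 300$ cents. A single-day request has one term in the sum over $d$; rollup mode sums over the window.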

### Example

```bash
# ANTHROPIC_API_KEY must hold a key with the read:analytics scope.
curl https://api.anthropic.com/v1/organizations/analytics/projects \
    -H 'anthropic-version: 2026-10-21' \
    -H "Authorization: Bearer $ANTHROPIC_API_KEY"
```
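
The request above returns a single page. A minimal sketch of following `next_page` until it is null, assuming the other query parameters are repeated unchanged on every request and that the cursor contains no double quotes. The function name `fetch_all_pages` is hypothetical.

```bash
# Hypothetical helper: print every page of results for one UTC day ($1).
fetch_all_pages() {
  day=$1 page=''
  while :; do
    # Assumption: date and limit are re-sent with each cursor.
    # The page parameter is added only once a cursor is known.
    # -f makes curl exit non-zero on HTTP errors such as 400.
    body=$(curl -fsS -G https://api.anthropic.com/v1/organizations/analytics/projects \
      -H 'anthropic-version: 2026-10-21' \
      -H "Authorization: Bearer $ANTHROPIC_API_KEY" \
      --data-urlencode "date=$day" \
      --data-urlencode 'limit=1000' \
      ${page:+--data-urlencode "page=$page"}) || return 1
    printf '%s\n' "$body"

    # A null next_page does not match the quoted pattern, so page becomes empty.
    page=$(printf '%s\n' "$body" | sed -n 's/.*"next_page" *: *"\([^"]*\)".*/\1/p')
    [ -n "$page" ] || break
  done
}
```

The cursor is opaque, so it is passed back exactly as received. `sed` keeps the sketch free of extra dependencies; a JSON-aware tool such as `jq` is sturdier for production scripts.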

#### Response (200)

```json
{
  "data": [
    {
      "attributed_list_price": "attributed_list_price",
      "created_at": "2019-12-27T18:11:19.117Z",
      "created_by": {
        "email_address": "email_address",
        "type": "user_actor",
        "user_id": "user_id"
      },
      "currency": "currency",
      "distinct_session_count": 0,
      "distinct_user_count": 0,
      "estimated_overage_spend": "estimated_overage_spend",
      "message_count": 0,
      "project_id": "project_id",
      "project_name": "project_name",
      "project_status": "active",
      "product": "product",
      "rbac_group_id": "rbac_group_id",
      "rbac_group_name": "rbac_group_name",
      "user_id": "user_id"
    }
  ],
  "next_page": "next_page"
}
```
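
The monetary fields arrive as decimal strings in the minor unit of `currency` (cents for USD) and may be null. A minimal sketch of formatting one such value for display; the function name `format_usd`, the `n/a` label, and the sample amount are hypothetical.

```bash
# Hypothetical helper: format a minor-unit amount (cents) as US dollars.
format_usd() {
  case $1 in
    null|'') echo 'n/a' ;;  # spend reporting disabled or data unavailable
    *) LC_ALL=C awk -v cents="$1" 'BEGIN { printf "%.2f USD\n", cents / 100 }' ;;
  esac
}

format_usd 123456  # prints "1234.56 USD"
format_usd null    # prints "n/a"
```

`awk` uses floating point and this output is rounded to two places, so it suits display only; keep the original strings for any further arithmetic.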