---
title: Projects
url: https://platform.claude.com/docs/en/api/beta/organization/apps/projects
---

# Projects

## Projects › Tags

### Get Project Tags

**GET** `/v1/organizations/apps/projects/{claude_project_id}/tags`

Retrieve a project's tags.

Not every project can have tags. See [Which projects can have tags](https://platform.claude.com/docs/en/manage-claude/project-tags?sdk=http#which-projects-can-have-tags).

**Accepted credentials:** an organization-level Admin API key with the `read:project_tags` scope.

Every request must include the beta header `anthropic-beta: ce-project-tags-2026-10-09`. The SDKs and the `ant` CLI send it for you. A request without it, or from an organization that doesn't have access to project tags, returns `404`. The Admin API for project tags is in beta for eligible Claude Enterprise organizations. See [Before you begin](https://platform.claude.com/docs/en/manage-claude/project-tags?sdk=http#before-you-begin).
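
The following is a minimal sketch of a read that sends the beta header and checks the HTTP status, so a `404` isn't mistaken for a project with no tags. The function name `get_project_tags` is hypothetical.

```bash
# Hypothetical helper: prints the response body on 200, returns 1 otherwise.
get_project_tags() {
  local project_id="$1" response code body

  # -w appends the HTTP status code on its own line after the body.
  response=$(curl -sS -w '\n%{http_code}' \
    "https://api.anthropic.com/v1/organizations/apps/projects/${project_id}/tags" \
    -H 'anthropic-version: 2026-10-21' \
    -H 'anthropic-beta: ce-project-tags-2026-10-09' \
    -H "Authorization: Bearer ${ANTHROPIC_API_KEY}") || return 1

  code=$(printf '%s\n' "$response" | tail -n 1)   # last line: status code
  body=$(printf '%s\n' "$response" | sed '$d')    # everything before it

  case "$code" in
    200)
      printf '%s\n' "$body"
      ;;
    404)
      # The beta header was sent, so check the organization's access.
      echo "404: check project tags access" >&2
      return 1
      ;;
    *)
      printf 'HTTP %s: %s\n' "$code" "$body" >&2
      return 1
      ;;
  esac
}
```

Call it as `get_project_tags "$CLAUDE_PROJECT_ID"`.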

#### Path parameters

- `claude_project_id: string`

  ID of the project. Treat it as an opaque string. These endpoints don't list projects. To get the ID, see [Find a project's ID](https://platform.claude.com/docs/en/manage-claude/project-tags?sdk=http#find-a-projects-id).

#### Headers

- `"anthropic-version": optional string`

  The version of the Claude API you want to use.

  Read more about [versioning and the version history](https://platform.claude.com/docs/en/api/versioning?sdk=http).

- `"anthropic-beta": array of AnthropicBeta`

  This endpoint is in beta: requests must send `ce-project-tags-2026-10-09` in this header.

  - `string`

  - `"computer-use-2024-10-22"`

  - `"computer-use-2025-01-24"`

  - `"output-128k-2025-02-19"`

  - `"mcp-client-2025-04-04"`

  - `"mcp-client-2025-11-20"`

  - `"dev-full-thinking-2025-05-14"`

  - `"interleaved-thinking-2025-05-14"`

  - `"code-execution-2025-05-22"`

  - `"context-1m-2025-08-07"`

  - `"context-management-2025-06-27"`

  - `"model-context-window-exceeded-2025-08-26"`

  - `"fast-mode-2026-02-01"`

  - `"output-300k-2026-03-24"`

  - `"user-profiles-2026-03-24"`

  - `"user-profiles-2026-08-18"`

  - `"user-profiles-2026-09-04"`

  - `"advisor-tool-2026-03-01"`

  - `"managed-agents-2026-04-01"`

  - `"dreaming-2026-04-21"`

  - `"thinking-token-count-2026-05-13"`

  - `"server-side-fallback-2026-06-01"`

  - `"server-side-fallback-2026-07-01"`

  - `"fallback-credit-2026-06-01"`

  - `"fallback-credit-2026-07-01"`

  - `"agent-memory-2026-07-22"`

  - `"mid-conversation-tool-changes-2026-07-01"`

  - `"compact-2026-01-12"`

  - `"computer-use-2025-11-24"`

  - `"mcp-tunnels-2026-06-22"`

  - `"structured-outputs-2025-11-13"`

  - `"task-budgets-2026-03-13"`

  - `"thinking-display-updates-2026-08-18"`

  - `"mid-conversation-output-config-2026-07-01"`

  - `"thinking-binding-controls-2026-08-01"`

  - `"mid-conversation-system-clear-at-2026-08-21"`

  - `"compact-2026-09-04"`

  - `"inline-tools-2026-09-15"`

  - `"mcp-client-2026-09-15"`

  - `"ce-plugins-2026-09-01"`

  - `"spend-limit-reads-2026-09-26"`

  - `"telemetry-destinations-2026-08-11"`

  - `"webhooks-2026-10-07"`

  - `"admin-user-sign-out-2026-10-08"`

  - `"message-threads-2026-08-12"`

  - `"analytics-usage-cost-2026-08-24"`

  - `"experimental-claude-tag-2026-10-21"`

  - `"admin-ip-allowlist-2026-10-22"`

  - `"ce-claude-code-managed-settings-2026-10-06"`

  - `"ce-connectors-2026-09-16"`

  - `"ce-project-tags-2026-10-09"`

  - `"efs-2026-10-01"`

  - `"google-managed-data-controls-2026-09-01"`

  - `"mcp-client-2026-11-21"`

  - `"platform-efs-attestation-2026-11-05"`

  - `"resumption-2026-10-08"`

  - `"thinking-display-titles-2026-12-01"`

  - `"user-profiles-billing-2026-10-01"`

#### Returns

- `BetaProjectTags object`

  A project's tags.

  - `type: "project_tags"`

    Object type. Always `project_tags`.

    default: `project_tags`

  - `claude_project_id: string`

    The project's ID. Treat it as an opaque string.

  - `tags: map[string]`

    The project's tags. Each name is a tag key's `key`, and each value is the project's value for that key. Archived keys are included. A key with no value is absent, and the object is empty when the project has no tags.
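
Because a key with no value is absent from `tags`, a client can treat a missing key as unset. A minimal sketch, assuming `jq` is installed; the function `tag_value`, the tag key `team`, and the sample response are hypothetical.

```bash
# Hypothetical helper: reads a response on stdin and prints the value for one key.
# `// empty` emits nothing for an absent key, and -e then exits with a nonzero status.
tag_value() {
  jq -er --arg key "$1" '.tags[$key] // empty'
}

# Hypothetical sample response with one tag.
response='{"claude_project_id":"example","tags":{"team":"search"},"type":"project_tags"}'

if value=$(printf '%s' "$response" | tag_value team); then
  echo "team is set to $value"
else
  echo "team has no value"
fi
```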

#### Errors

Any method can also return the general [HTTP errors](https://platform.claude.com/docs/en/api/errors?sdk=http).

Each code below is the value of `error.details.error_code` in the response body.

- `cmek_key_disabled` (HTTP status 400)

  The workspace's customer-managed encryption key is disabled or revoked. Re-enable the key, then retry.

- `sandbox_egress_restricted` (HTTP status 403)

  The request came from a Claude sandbox with restricted network access, and such sandboxes can't call this endpoint. Send the request from outside the sandbox, or from a sandbox with unrestricted network access.
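
One way to act on these codes is to read `error_code` from the error body and branch on it. In this sketch, `error_code` and `explain_error` are hypothetical helpers, the sample body is trimmed to the documented field, and the `sed` pattern assumes `error_code` appears only once in the body.

```bash
# Hypothetical helper: prints the error_code string found in the JSON on stdin.
# Assumption: the field appears once; a JSON parser is more robust.
error_code() {
  sed -n 's/.*"error_code"[[:space:]]*:[[:space:]]*"\([^"]*\)".*/\1/p'
}

# Hypothetical helper: maps an error body on stdin to the documented remedy.
explain_error() {
  case "$(error_code)" in
    cmek_key_disabled)
      echo "Re-enable the customer-managed encryption key, then retry." ;;
    sandbox_egress_restricted)
      echo "Send the request from a location with unrestricted network access." ;;
    *)
      echo "No endpoint-specific code. Check the general HTTP errors." ;;
  esac
}

# Trimmed sample body containing only the documented field.
printf '%s\n' '{"error":{"details":{"error_code":"cmek_key_disabled"}}}' | explain_error
```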

#### Example

```bash
curl "https://api.anthropic.com/v1/organizations/apps/projects/$CLAUDE_PROJECT_ID/tags" \
    -H 'anthropic-version: 2026-10-21' \
    -H 'anthropic-beta: ce-project-tags-2026-10-09' \
    -H "Authorization: Bearer $ANTHROPIC_API_KEY"
```

##### Response (200)

```json
{
  "claude_project_id": "claude_project_id",
  "tags": {
    "foo": "string"
  },
  "type": "project_tags"
}
```

### Update Project Tags

**POST** `/v1/organizations/apps/projects/{claude_project_id}/tags`

Set or remove a project's tags. The changes are merged into the project's existing tags, and keys you don't name keep their values.

Not every project can have tags. See [Which projects can have tags](https://platform.claude.com/docs/en/manage-claude/project-tags?sdk=http#which-projects-can-have-tags).

If you set a tag using an upgraded project's classic ID, the tag stays on the classic project and doesn't reach the upgraded project.

The update is all or nothing: on the project that the request names, either all of the changes apply or none do. A project can have values for at most 16 tag keys, including archived keys. The limit applies to the merged result, so a project at the limit can remove one tag and add another in a single request.
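
The merge rules can be modeled locally, as in this sketch for Bash 4 or later. It illustrates the documented behavior and isn't the server's implementation. The function `apply_changes`, the tag keys, and the argument format (`key=value` sets a value, a bare `key` stands in for `null`) are hypothetical.

```bash
# Hypothetical current tags on a project.
declare -A tags=([team]=search [env]=prod)

# Hypothetical model of the merge: key=value sets, a bare key removes.
apply_changes() {
  local -A result=()
  local key change

  # Work on a copy so a rejected request leaves the tags unchanged.
  for key in "${!tags[@]}"; do result[$key]=${tags[$key]}; done

  for change in "$@"; do
    key=${change%%=*}
    if [[ $change == *=* ]]; then
      result[$key]=${change#*=}
    else
      unset "result[$key]"
    fi
  done

  # The 16-key limit is checked against the merged result only.
  (( ${#result[@]} <= 16 )) || return 1

  # Commit every change at once.
  tags=()
  for key in "${!result[@]}"; do tags[$key]=${result[$key]}; done
}

# Adds region, removes env, and keeps team because it isn't named.
apply_changes region=eu env
```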

**Accepted credentials:** an organization-level Admin API key with the `write:project_tags` scope.

Every request must include the beta header `anthropic-beta: ce-project-tags-2026-10-09`. The SDKs and the `ant` CLI send it for you. A request without it, or from an organization that doesn't have access to project tags, returns `404`. The Admin API for project tags is in beta for eligible Claude Enterprise organizations. See [Before you begin](https://platform.claude.com/docs/en/manage-claude/project-tags?sdk=http#before-you-begin).

A write that returns `503` may still have been applied. Retrying it is safe.
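
A minimal retry loop might look like the following. The function name `update_project_tags`, the limit of four attempts, and the exponential backoff are assumptions chosen for illustration.

```bash
# Hypothetical helper: resends the same body when the API returns 503.
update_project_tags() {
  local project_id="$1" body="$2" attempt response code

  # Assumption: four attempts, waiting 2, 4, then 8 seconds between them.
  for attempt in 1 2 3 4; do
    # -d makes this a POST; -w appends the status code after the body.
    response=$(curl -sS -w '\n%{http_code}' \
      "https://api.anthropic.com/v1/organizations/apps/projects/${project_id}/tags" \
      -H 'Content-Type: application/json' \
      -H 'anthropic-version: 2026-10-21' \
      -H 'anthropic-beta: ce-project-tags-2026-10-09' \
      -H "Authorization: Bearer ${ANTHROPIC_API_KEY}" \
      -d "$body") || return 1
    code=$(printf '%s\n' "$response" | tail -n 1)

    # Any status other than 503 is final: print the body and stop.
    if [ "$code" != 503 ]; then
      printf '%s\n' "$response" | sed '$d'
      if [ "$code" = 200 ]; then return 0; else return 1; fi
    fi

    if [ "$attempt" -lt 4 ]; then sleep $((1 << attempt)); fi
  done

  echo "Still 503 after 4 attempts; the write may have been applied." >&2
  return 1
}
```

The loop retries only `503`, the status this page documents as safe to retry. If every attempt fails, read the project's tags to find out whether the write was applied.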

#### Path parameters

- `claude_project_id: string`

  ID of the project. Treat it as an opaque string. These endpoints don't list projects. To get the ID, see [Find a project's ID](https://platform.claude.com/docs/en/manage-claude/project-tags?sdk=http#find-a-projects-id).

#### Headers

- `"anthropic-version": optional string`

  The version of the Claude API you want to use.

  Read more about [versioning and the version history](https://platform.claude.com/docs/en/api/versioning?sdk=http).

- `"anthropic-beta": array of AnthropicBeta`

  This endpoint is in beta: requests must send `ce-project-tags-2026-10-09` in this header.

  - `string`

  - `"computer-use-2024-10-22"`

  - `"computer-use-2025-01-24"`

  - `"output-128k-2025-02-19"`

  - `"mcp-client-2025-04-04"`

  - `"mcp-client-2025-11-20"`

  - `"dev-full-thinking-2025-05-14"`

  - `"interleaved-thinking-2025-05-14"`

  - `"code-execution-2025-05-22"`

  - `"context-1m-2025-08-07"`

  - `"context-management-2025-06-27"`

  - `"model-context-window-exceeded-2025-08-26"`

  - `"fast-mode-2026-02-01"`

  - `"output-300k-2026-03-24"`

  - `"user-profiles-2026-03-24"`

  - `"user-profiles-2026-08-18"`

  - `"user-profiles-2026-09-04"`

  - `"advisor-tool-2026-03-01"`

  - `"managed-agents-2026-04-01"`

  - `"dreaming-2026-04-21"`

  - `"thinking-token-count-2026-05-13"`

  - `"server-side-fallback-2026-06-01"`

  - `"server-side-fallback-2026-07-01"`

  - `"fallback-credit-2026-06-01"`

  - `"fallback-credit-2026-07-01"`

  - `"agent-memory-2026-07-22"`

  - `"mid-conversation-tool-changes-2026-07-01"`

  - `"compact-2026-01-12"`

  - `"computer-use-2025-11-24"`

  - `"mcp-tunnels-2026-06-22"`

  - `"structured-outputs-2025-11-13"`

  - `"task-budgets-2026-03-13"`

  - `"thinking-display-updates-2026-08-18"`

  - `"mid-conversation-output-config-2026-07-01"`

  - `"thinking-binding-controls-2026-08-01"`

  - `"mid-conversation-system-clear-at-2026-08-21"`

  - `"compact-2026-09-04"`

  - `"inline-tools-2026-09-15"`

  - `"mcp-client-2026-09-15"`

  - `"ce-plugins-2026-09-01"`

  - `"spend-limit-reads-2026-09-26"`

  - `"telemetry-destinations-2026-08-11"`

  - `"webhooks-2026-10-07"`

  - `"admin-user-sign-out-2026-10-08"`

  - `"message-threads-2026-08-12"`

  - `"analytics-usage-cost-2026-08-24"`

  - `"experimental-claude-tag-2026-10-21"`

  - `"admin-ip-allowlist-2026-10-22"`

  - `"ce-claude-code-managed-settings-2026-10-06"`

  - `"ce-connectors-2026-09-16"`

  - `"ce-project-tags-2026-10-09"`

  - `"efs-2026-10-01"`

  - `"google-managed-data-controls-2026-09-01"`

  - `"mcp-client-2026-11-21"`

  - `"platform-efs-attestation-2026-11-05"`

  - `"resumption-2026-10-08"`

  - `"thinking-display-titles-2026-12-01"`

  - `"user-profiles-billing-2026-10-01"`

#### Body parameters

- `tags: map[string]`

  Changes to merge into the project's tags, naming at most 64 tag keys. Each name must match a tag key's `key` exactly, including letter case. A string of 1 to 256 characters sets or replaces the tag key's value, and `null` removes it. Tag keys that you don't name keep their values, and `{}` changes nothing.
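
The following sketch builds a request body that sets some keys and removes others. The helpers `json_escape` and `build_tags_body`, the tag keys `team` and `env`, and the argument format (`key=value` sets a value, a bare `key` sends `null`) are hypothetical. It assumes that keys contain no `=` and that arguments contain no control characters.

```bash
# Hypothetical helper: escapes backslashes and double quotes for a JSON string.
json_escape() {
  printf '%s' "$1" | sed 's/[\\"]/\\&/g'
}

# Hypothetical helper: key=value sets a value, a bare key sends null.
# Assumption: keys contain no "=" character.
build_tags_body() {
  local sep='' change

  if [ "$#" -gt 64 ]; then
    echo "A request can name at most 64 tag keys." >&2
    return 1
  fi

  printf '{"tags":{'
  for change in "$@"; do
    case "$change" in
      *=*)
        printf '%s"%s":"%s"' "$sep" \
          "$(json_escape "${change%%=*}")" "$(json_escape "${change#*=}")" ;;
      *)
        printf '%s"%s":null' "$sep" "$(json_escape "$change")" ;;
    esac
    sep=','
  done
  printf '}}\n'
}

build_tags_body team=search env   # {"tags":{"team":"search","env":null}}
build_tags_body                   # {"tags":{}}
```

To send the result, pass it to `curl` as `-d "$(build_tags_body team=search env)"`.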

#### Returns

- `BetaProjectTags object`

  A project's tags.

  - `type: "project_tags"`

    Object type. Always `project_tags`.

    default: `project_tags`

  - `claude_project_id: string`

    The project's ID. Treat it as an opaque string.

  - `tags: map[string]`

    The project's tags. Each name is a tag key's `key`, and each value is the project's value for that key. Archived keys are included. A key with no value is absent, and the object is empty when the project has no tags.

#### Errors

Any method can also return the general [HTTP errors](https://platform.claude.com/docs/en/api/errors?sdk=http).

Each code below is the value of `error.details.error_code` in the response body.

- `cmek_key_disabled` (HTTP status 400)

  The workspace's customer-managed encryption key is disabled or revoked. Re-enable the key, then retry.

- `invalid_tag_value` (HTTP status 400)

  A tag value is invalid. A value must be a string of 1 to 256 characters with no leading or trailing whitespace, no `anthropic:` prefix in any letter case, and no control, line-break, invisible, or blank-looking characters. A project's tags also accept `null`, which removes a key's value.

- `tag_key_archived` (HTTP status 400)

  The tag key is archived. Values cannot be added to it, and a project's value for it can only be removed or sent back unchanged.

- `tag_value_archived` (HTTP status 400)

  The tag key accepts any value except the archived values on its list, and this value is archived. Only a project that already has the value can keep it. Use another value.

- `tag_value_not_on_list` (HTTP status 400)

  The tag key accepts only the active values on its list, or the value the project already has. Add the value to the list first. If the value is archived, make it active again in claude.ai's settings.

- `too_many_unlisted_tag_values` (HTTP status 400)

  The tag key accepts any value and has reached its limit of distinct values that are not on its list. Use a value the key has had before, use another tag key, or have an owner switch the key to a list in claude.ai's settings and add the value to the list.

- `unknown_tag_key` (HTTP status 400)

  A key in `tags` does not exactly match the name of any of the organization's tag keys. Matching is case-sensitive.

- `sandbox_egress_restricted` (HTTP status 403)

  The request came from a Claude sandbox with restricted network access, and such sandboxes can't call this endpoint. Send the request from outside the sandbox, or from a sandbox with unrestricted network access.
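
Some `invalid_tag_value` errors can be caught before the request is sent. This partial check is a sketch: `is_plausible_tag_value` is a hypothetical helper, it assumes a UTF-8 locale so that length is counted in characters, and it doesn't attempt to detect invisible or blank-looking Unicode characters.

```bash
# Hypothetical, partial pre-check. The API remains the authority on validity.
is_plausible_tag_value() {
  local value="$1"

  # Length must be 1 to 256 characters (assumes a UTF-8 locale).
  if [ "${#value}" -lt 1 ] || [ "${#value}" -gt 256 ]; then
    return 1
  fi

  case "$value" in
    [[:space:]]* | *[[:space:]]) return 1 ;;            # leading or trailing whitespace
    *[[:cntrl:]]*) return 1 ;;                          # control characters, including newlines
    [Aa][Nn][Tt][Hh][Rr][Oo][Pp][Ii][Cc]:*) return 1 ;; # anthropic: prefix in any case
  esac
  return 0
}

if is_plausible_tag_value "Anthropic:internal"; then
  echo "send it"
else
  echo "rejected locally"
fi
```

A value that passes can still fail with one of the other codes.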

#### Example

```bash
curl "https://api.anthropic.com/v1/organizations/apps/projects/$CLAUDE_PROJECT_ID/tags" \
    -H 'Content-Type: application/json' \
    -H 'anthropic-version: 2026-10-21' \
    -H 'anthropic-beta: ce-project-tags-2026-10-09' \
    -H "Authorization: Bearer $ANTHROPIC_API_KEY" \
    -d '{
          "tags": {
            "foo": "x"
          }
        }'
```

##### Response (200)

```json
{
  "claude_project_id": "claude_project_id",
  "tags": {
    "foo": "string"
  },
  "type": "project_tags"
}
```