---
title: Providers
url: https://platform.claude.com/docs/en/api/beta/user_profiles/providers
---

# Providers

## Providers › Google › Data Controls

### Get Google-Managed Data Controls

**GET** `/v1/user_profiles/{user_profile_id}/providers/google/data_controls`

Get a user profile's encryption keys and storage buckets for Claude on Google Cloud's Agent Platform, along with each region's status.

#### Path parameters

- `user_profile_id: string`

  The ID of the user profile whose Google-managed data controls you want to retrieve (`uprof_...`).

#### Headers

- `"anthropic-version": optional string`

  The version of the Claude API you want to use.

  Read more about [versioning and our version history](https://platform.claude.com/docs/en/api/versioning?sdk=http).

- `"anthropic-beta": optional array of AnthropicBeta`

  Although the header is listed as optional, this endpoint is in beta, so requests must include `google-managed-data-controls-2026-09-01` in it.

  - `string`

  - `"computer-use-2024-10-22"`

  - `"computer-use-2025-01-24"`

  - `"output-128k-2025-02-19"`

  - `"mcp-client-2025-04-04"`

  - `"mcp-client-2025-11-20"`

  - `"dev-full-thinking-2025-05-14"`

  - `"interleaved-thinking-2025-05-14"`

  - `"code-execution-2025-05-22"`

  - `"context-1m-2025-08-07"`

  - `"context-management-2025-06-27"`

  - `"model-context-window-exceeded-2025-08-26"`

  - `"fast-mode-2026-02-01"`

  - `"output-300k-2026-03-24"`

  - `"user-profiles-2026-03-24"`

  - `"user-profiles-2026-08-18"`

  - `"user-profiles-2026-09-04"`

  - `"advisor-tool-2026-03-01"`

  - `"managed-agents-2026-04-01"`

  - `"dreaming-2026-04-21"`

  - `"thinking-token-count-2026-05-13"`

  - `"server-side-fallback-2026-06-01"`

  - `"server-side-fallback-2026-07-01"`

  - `"fallback-credit-2026-06-01"`

  - `"fallback-credit-2026-07-01"`

  - `"agent-memory-2026-07-22"`

  - `"mid-conversation-tool-changes-2026-07-01"`

  - `"compact-2026-01-12"`

  - `"computer-use-2025-11-24"`

  - `"mcp-tunnels-2026-06-22"`

  - `"structured-outputs-2025-11-13"`

  - `"task-budgets-2026-03-13"`

  - `"thinking-display-updates-2026-08-18"`

  - `"mid-conversation-output-config-2026-07-01"`

  - `"thinking-binding-controls-2026-08-01"`

  - `"mid-conversation-system-clear-at-2026-08-21"`

  - `"compact-2026-09-04"`

  - `"inline-tools-2026-09-15"`

  - `"mcp-client-2026-09-15"`

  - `"ce-plugins-2026-09-01"`

  - `"spend-limit-reads-2026-09-26"`

  - `"telemetry-destinations-2026-08-11"`

  - `"webhooks-2026-10-07"`

  - `"admin-user-sign-out-2026-10-08"`

  - `"message-threads-2026-08-12"`

  - `"analytics-usage-cost-2026-08-24"`

  - `"experimental-claude-tag-2026-10-21"`

  - `"admin-ip-allowlist-2026-10-22"`

  - `"ce-claude-code-managed-settings-2026-10-06"`

  - `"ce-connectors-2026-09-16"`

  - `"ce-project-tags-2026-10-09"`

  - `"efs-2026-10-01"`

  - `"google-managed-data-controls-2026-09-01"`

  - `"mcp-client-2026-11-21"`

  - `"platform-efs-attestation-2026-11-05"`

  - `"resumption-2026-10-08"`

  - `"thinking-display-titles-2026-12-01"`

  - `"user-profiles-billing-2026-10-01"`

- `"anthropic-workspace-id": optional string`

  Optional header to select the Workspace for this request. The value is a Workspace ID (for example, `wrkspc_011CZkZaBF1tNoB5wlCeusgy`).

  Only needed for credentials that can act on more than one Workspace. A credential that belongs to a specific Workspace may omit it; if sent, it must match that Workspace.
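
The header rules above can be sketched as a small helper that always sends the required beta value and adds `anthropic-workspace-id` only when a Workspace ID is supplied. The function name `data_controls_headers` is hypothetical, and the version and beta values are copied from the curl example on this page.

```bash
# Hypothetical helper: print one request header per line.
# Usage: data_controls_headers [workspace_id]
data_controls_headers() {
  local workspace_id="${1:-}"

  # Values copied from the curl example on this page.
  echo "anthropic-version: 2026-10-21"
  echo "anthropic-beta: user-profiles-2026-09-04,google-managed-data-controls-2026-09-01"

  # Add the Workspace header only when the caller passed an ID.
  if [ -n "$workspace_id" ]; then
    echo "anthropic-workspace-id: $workspace_id"
  fi
}

data_controls_headers "wrkspc_011CZkZaBF1tNoB5wlCeusgy"
```

With curl 7.55.0 or later, you can save this output to a file and pass it as `-H @headers.txt` (a hypothetical file name). The authentication header is not included and must be added separately.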

#### Returns

- `BetaGoogleManagedDataControls object`

  A user profile's encryption key and storage bucket settings for Claude on Google Cloud's Agent Platform. Every user profile has one of these objects. You can read and update it, but not create or delete it.

  Keys and buckets are set for each region. A request's region depends on the Google endpoint it is sent to:

  - `us` is the US multi-region endpoint and the regional endpoint of every location whose name starts with `us-`.

  - `eu` is the EU multi-region endpoint and the regional endpoint of every location whose name starts with `europe-`.

  - `sg` is the `asia-southeast1` regional endpoint.

  - `global` is the global endpoint, wherever Google serves the request.

  Anthropic may add regions.

  - `type: "google_managed_data_controls"`

    Object type. Always `google_managed_data_controls`.

  - `bucket_label_value: string`

    The label value that every bucket set up for this profile must have. It never changes.

  - `cmek: BetaGoogleManagedCMEKControl`

    The customer-managed encryption key control: the key in the end customer's Google Cloud KMS that is set for each region.

    - `BetaGoogleManagedCMEKDisabled object`

      The control is off and has no keys.

      - `type: "disabled"`

      - `retired_keys: array of BetaGoogleManagedRetiredKey`

        Keys that a region has retired, earliest `expires_at` first.

        - `expires_at: string`

          When this entry is removed, in RFC 3339 format.

          format: date-time

        - `external_key_id: string`

          The ID of the retired External Key (`ekey_...`).

        - `region: string`

          The code of the region that retired the key.

    - `BetaGoogleManagedCMEKEnabled object`

      The control is on and has a key for at least one region.

      - `type: "enabled"`

      - `external_key_ids: map[string]`

        The ID of the External Key configured for each region (`ekey_...`), keyed by region code. A region with no key is left out.

      - `retired_keys: array of BetaGoogleManagedRetiredKey`

        Keys that a region has retired, earliest `expires_at` first.

        - `expires_at: string`

          When this entry is removed, in RFC 3339 format.

          format: date-time

        - `external_key_id: string`

          The ID of the retired External Key (`ekey_...`).

        - `region: string`

          The code of the region that retired the key.

      - `status: map[BetaGoogleManagedCMEKRegionStatus]`

        Each region's status for the control, keyed by region code. A region that is not offered to your organization may have no entry, and Anthropic may add regions.

        - `BetaGoogleManagedCMEKRegionNotConfigured object`

          No key is set for this region.

          - `type: "not_configured"`

          - `effective_external_key_id: string or null`

            The ID of the External Key that the region applies now (`ekey_...`). While a replacement key is `pending` or `failed`, this is the previous key. `null` when the region applies no key.

        - `BetaGoogleManagedCMEKRegionPending object`

          The region is validating the configured key, or the key has passed validation but the region has not yet started applying it.

          - `type: "pending"`

          - `effective_external_key_id: string or null`

            The ID of the External Key that the region applies now (`ekey_...`). While a replacement key is `pending` or `failed`, this is the previous key. `null` when the region applies no key.

          - `error: string or null`

            Why the latest validation attempt failed. `null` when no attempt has failed.

        - `BetaGoogleManagedCMEKRegionActive object`

          The configured key passed validation, and the region applies it.

          - `type: "active"`

          - `effective_external_key_id: string or null`

            The ID of the External Key that the region applies now (`ekey_...`). While a replacement key is `pending` or `failed`, this is the previous key. `null` when the region applies no key.

          - `error: string or null`

            Why Google Cloud KMS refused the region's latest use of the key. `null` when the region has no refusal to report. A `null` does not mean that the key works.

          - `last_checked_at: string or null`

            When the region last received a successful response from Google Cloud KMS for the key, in RFC 3339 format. `null` when there is none to report.

            format: date-time

          - `validated_at: string`

            When the status last became `active`, in RFC 3339 format.

            format: date-time

        - `BetaGoogleManagedCMEKRegionFailed object`

          The region stopped retrying validation before the configured key passed. To restart validation, send a key for the region again. It can be the same key.

          - `type: "failed"`

          - `effective_external_key_id: string or null`

            The ID of the External Key that the region applies now (`ekey_...`). While a replacement key is `pending` or `failed`, this is the previous key. `null` when the region applies no key.

          - `error: string`

            Why the region cannot use the configured key.

        - `BetaGoogleManagedCMEKRegionSuspended object`

          Anthropic has withdrawn or paused its approval of customer-managed keys for this profile, so the region does not apply the control.

          - `type: "suspended"`

          - `effective_external_key_id: string or null`

            The ID of the External Key that the region applies now (`ekey_...`). While a replacement key is `pending` or `failed`, this is the previous key. `null` when the region applies no key.

  - `storage: BetaGoogleManagedStorageControl`

    The customer-owned storage control: the end customer's Cloud Storage bucket that is set for each region.

    - `BetaGoogleManagedStorageDisabled object`

      The control is off and has no buckets.

      - `type: "disabled"`

      - `retired_buckets: array of BetaGoogleManagedRetiredBucket`

        Buckets that a region has retired, earliest `expires_at` first.

        - `bucket_name: string`

          The bucket's Cloud Storage name.

        - `expires_at: string`

          When this entry is removed, in RFC 3339 format.

          format: date-time

        - `project_number: string`

          The number of the Google Cloud project that holds the bucket, in decimal.

        - `region: string`

          The code of the region that retired the bucket.

    - `BetaGoogleManagedStorageEnabled object`

      The control is on and has a bucket for at least one region.

      - `type: "enabled"`

      - `buckets: map[BetaGoogleManagedStorageBucket]`

        The bucket configured for each region, keyed by region code. A region with no bucket is left out.

        - `bucket_name: string`

          The bucket's Cloud Storage name.

        - `kms_key_name: string or null`

          The resource name of the Cloud KMS key that the bucket uses by default to encrypt objects. `null` until the region has confirmed the bucket, or when the bucket has no default key.

        - `location: string or null`

          The bucket's location, as Cloud Storage reports it. `null` until the region has confirmed the bucket.

        - `project_id: string or null`

          The ID of the project that holds the bucket. `null` until the region has confirmed the bucket.

        - `project_number: string`

          The number of the Google Cloud project that holds the bucket, in decimal.

      - `retired_buckets: array of BetaGoogleManagedRetiredBucket`

        Buckets that a region has retired, earliest `expires_at` first.

        - `bucket_name: string`

          The bucket's Cloud Storage name.

        - `expires_at: string`

          When this entry is removed, in RFC 3339 format.

          format: date-time

        - `project_number: string`

          The number of the Google Cloud project that holds the bucket, in decimal.

        - `region: string`

          The code of the region that retired the bucket.

      - `status: map[BetaGoogleManagedStorageRegionStatus]`

        Each region's status for the control, keyed by region code. A region that is not offered to your organization may have no entry, and Anthropic may add regions.

        - `BetaGoogleManagedStorageRegionNotConfigured object`

          No bucket is set for this region.

          - `type: "not_configured"`

          - `effective_bucket: BetaGoogleManagedBucketReference or null`

            The bucket that the region applies now. While a replacement bucket is `pending` or `failed`, this is the previous bucket. `null` when the region applies no bucket.

            - `bucket_name: string`

              The bucket's Cloud Storage name.

            - `project_number: string`

              The number of the Google Cloud project that holds the bucket, in decimal.

        - `BetaGoogleManagedStorageRegionPending object`

          The region is verifying the configured bucket.

          - `type: "pending"`

          - `effective_bucket: BetaGoogleManagedBucketReference or null`

            The bucket that the region applies now. While a replacement bucket is `pending` or `failed`, this is the previous bucket. `null` when the region applies no bucket.

          - `failed_checks: array of BetaGoogleManagedStorageFailedCheck`

            The checks that failed in the latest reported verification attempt. Empty when none has failed.

            - `check: "label_mismatch" or "location_mismatch" or "encryption" or 8 more`

              Which check failed, such as `label_mismatch` or `grant_mismatch`. Anthropic may add values.

              - `"label_mismatch"`

              - `"location_mismatch"`

              - `"encryption"`

              - `"versioning"`

              - `"bucket_settings"`

              - `"lifecycle_rules"`

              - `"deletion_policy"`

              - `"grant_mismatch"`

              - `"kms_key_refused"`

              - `"probe_failed"`

              - `"project_not_verified"`

            - `message: string`

              What failed and, where the end customer can fix it, what to change.

            - `role: "ingest" or "read" or "maintenance" or 2 more or null`

              When the check concerns one of the accounts that Anthropic uses to reach the bucket, the kind of access that account has, such as `ingest`. `null` for any other check. Anthropic may add values.

              - `"ingest"`

              - `"read"`

              - `"maintenance"`

              - `"media_erasure"`

              - `"verify"`

        - `BetaGoogleManagedStorageRegionActive object`

          The configured bucket passed verification, and the region applies it.

          - `type: "active"`

          - `effective_bucket: BetaGoogleManagedBucketReference or null`

            The bucket that the region applies now. While a replacement bucket is `pending` or `failed`, this is the previous bucket. `null` when the region applies no bucket.

          - `failed_checks: array of BetaGoogleManagedStorageFailedCheck`

            The checks that failed in the latest reported daily verification. Empty when that verification passed.

            - `check: "label_mismatch" or "location_mismatch" or "encryption" or 8 more`

              Which check failed, such as `label_mismatch` or `grant_mismatch`. Anthropic may add values.

            - `message: string`

              What failed and, where the end customer can fix it, what to change.

            - `role: "ingest" or "read" or "maintenance" or 2 more or null`

              When the check concerns one of the accounts that Anthropic uses to reach the bucket, the kind of access that account has, such as `ingest`. `null` for any other check. Anthropic may add values.

          - `validated_at: string`

            When the status last became `active`, in RFC 3339 format.

            format: date-time

        - `BetaGoogleManagedStorageRegionFailed object`

          The region stopped retrying verification before the configured bucket passed. To restart verification, send a bucket for the region again. It can be the same bucket.

          - `type: "failed"`

          - `effective_bucket: BetaGoogleManagedBucketReference or null`

            The bucket that the region applies now. While a replacement bucket is `pending` or `failed`, this is the previous bucket. `null` when the region applies no bucket.

          - `failed_checks: array of BetaGoogleManagedStorageFailedCheck`

            The checks that failed in the last reported verification attempt.

            - `check: "label_mismatch" or "location_mismatch" or "encryption" or 8 more`

              Which check failed, such as `label_mismatch` or `grant_mismatch`. Anthropic may add values.

            - `message: string`

              What failed and, where the end customer can fix it, what to change.

            - `role: "ingest" or "read" or "maintenance" or 2 more or null`

              When the check concerns one of the accounts that Anthropic uses to reach the bucket, the kind of access that account has, such as `ingest`. `null` for any other check. Anthropic may add values.

        - `BetaGoogleManagedStorageRegionSuspended object`

          Anthropic has withdrawn or paused its approval of customer-owned storage for this profile, so the region does not apply the control.

          - `type: "suspended"`

          - `effective_bucket: BetaGoogleManagedBucketReference or null`

            The bucket that the region applies now. While a replacement bucket is `pending` or `failed`, this is the previous bucket. `null` when the region applies no bucket.

  - `updated_at: string`

    When an update last changed a control, or a region's status last changed, in RFC 3339 format. This value does not change when a region enters or leaves `suspended`, when only `last_checked_at` changes, or when a retired entry is removed.

    format: date-time

  - `user_profile_id: string`

    The ID of the user profile that these controls belong to (`uprof_...`).
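
The region rules in the object description above can be sketched as a lookup from an endpoint location to a region code. The function name `region_for_location` is hypothetical, and using the labels `us`, `eu`, and `global` as inputs for the multi-region and global endpoints is an assumption made for this sketch.

```bash
# Hypothetical helper: map an endpoint location to a region code.
# Assumption: the multi-region and global endpoints are passed in as
# "us", "eu", and "global".
region_for_location() {
  case "$1" in
    us | us-*) echo "us" ;;            # US multi-region or any us-* location
    eu | europe-*) echo "eu" ;;        # EU multi-region or any europe-* location
    asia-southeast1) echo "sg" ;;      # exact match only
    global) echo "global" ;;
    *)
      # No rule on this page covers the location, so report it and fail.
      echo "no documented region for location: $1" >&2
      return 1
      ;;
  esac
}

region_for_location "us-east5"         # prints "us"
region_for_location "europe-west1"     # prints "eu"
region_for_location "asia-southeast1"  # prints "sg"
```

Because Anthropic may add regions, the sketch fails on an unrecognized location instead of guessing a default.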

#### Example

```bash
# Requires USER_PROFILE_ID (uprof_...) and ANTHROPIC_API_KEY in the environment.
curl "https://api.anthropic.com/v1/user_profiles/$USER_PROFILE_ID/providers/google/data_controls" \
    -H 'anthropic-version: 2026-10-21' \
    -H 'anthropic-beta: user-profiles-2026-09-04,google-managed-data-controls-2026-09-01' \
    -H "Authorization: Bearer $ANTHROPIC_API_KEY"
```

##### Response (200)

```json
{
  "bucket_label_value": "2f6d8c3a-91b4-4e57-8a0c-d5e1f7b3a924",
  "cmek": {
    "retired_keys": [
      {
        "expires_at": "2026-09-29T09:14:03Z",
        "external_key_id": "ekey_01SDCCSbTxrXDpWc1phhtcfK",
        "region": "us"
      }
    ],
    "type": "disabled"
  },
  "storage": {
    "retired_buckets": [],
    "type": "disabled"
  },
  "type": "google_managed_data_controls",
  "updated_at": "2026-08-30T09:14:03Z",
  "user_profile_id": "uprof_011CZkZCu8hGbp5mYRQgUmz9"
}
```
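
In the response above both controls are `disabled`, so neither has a `status` map. A client that handles both shapes might look like this minimal sketch, which summarizes each region's CMEK status. The function names and message wording are hypothetical, and `report_cmek_status` assumes `jq` is installed.

```bash
# Hypothetical helper: describe a CMEK region status type.
describe_cmek_status() {
  case "$1" in
    not_configured) echo "no key set" ;;
    pending) echo "waiting for validation or rollout" ;;
    active) echo "key applied; check error for KMS refusals" ;;
    failed) echo "send a key again to restart validation" ;;
    suspended) echo "control not applied; approval withdrawn or paused" ;;
    *) echo "unrecognized status: $1" ;;
  esac
}

# Hypothetical helper: read a response body on stdin and print one line
# per region. Assumption: jq is available. A disabled control has no
# status field, so "// {}" substitutes an empty map and nothing prints.
report_cmek_status() {
  jq -r '.cmek.status // {} | to_entries[] | "\(.key) \(.value.type)"' |
    while read -r region status_type; do
      echo "$region: $(describe_cmek_status "$status_type")"
    done
}

describe_cmek_status "failed"  # prints "send a key again to restart validation"
```

To use it, pipe the output of the GET request into `report_cmek_status`. The storage control uses the same five status types, so a similar loop over `.storage.status` should work with bucket-specific messages.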

### Update Google-Managed Data Controls

**POST** `/v1/user_profiles/{user_profile_id}/providers/google/data_controls`

Turn a control on or off, or change the key or bucket set for a region. Controls and regions that you leave out stay as they are.
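
To show how a partial update combines with the existing settings, the sketch below models the `external_key_ids` rules from the body parameters locally: an ID sets a region's key, `null` removes it, and an omitted region is kept. It does not call the API. The function name `apply_key_update`, the `region=key` notation, and the key IDs are hypothetical.

```bash
# Hypothetical local model of the merge rules; not the server's code.
# Both arguments are space-separated region=key pairs.
apply_key_update() {
  local current="$1" update="$2" result="" entry

  # Keep every region that the update does not mention.
  for entry in $current; do
    case " $update " in
      *" ${entry%%=*}="*) ;;               # mentioned: handled in the next loop
      *) result="$result $entry" ;;
    esac
  done

  # Add the regions that the update sets; skip the ones it sets to null.
  for entry in $update; do
    [ "${entry#*=}" = "null" ] || result="$result $entry"
  done

  # An enabled control must keep a key in at least one region.
  if [ -z "$result" ]; then
    echo "at least one region must have a key" >&2
    return 1
  fi
  echo "${result# }"
}

# Keeps us, removes eu, adds sg: prints "us=ekey_A sg=ekey_C"
apply_key_update "us=ekey_A eu=ekey_B" "eu=null sg=ekey_C"
```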

#### Path parameters

- `user_profile_id: string`

  The ID of the user profile whose Google-managed data controls you want to update (`uprof_...`).

#### Headers

- `"anthropic-version": optional string`

  The version of the Claude API you want to use.

  Read more about [versioning and our version history](https://platform.claude.com/docs/en/api/versioning?sdk=http).

- `"anthropic-beta": optional array of AnthropicBeta`

  Although the header is listed as optional, this endpoint is in beta, so requests must include `google-managed-data-controls-2026-09-01` in it.

  - `string`

  - `"computer-use-2024-10-22"`

  - `"computer-use-2025-01-24"`

  - `"output-128k-2025-02-19"`

  - `"mcp-client-2025-04-04"`

  - `"mcp-client-2025-11-20"`

  - `"dev-full-thinking-2025-05-14"`

  - `"interleaved-thinking-2025-05-14"`

  - `"code-execution-2025-05-22"`

  - `"context-1m-2025-08-07"`

  - `"context-management-2025-06-27"`

  - `"model-context-window-exceeded-2025-08-26"`

  - `"fast-mode-2026-02-01"`

  - `"output-300k-2026-03-24"`

  - `"user-profiles-2026-03-24"`

  - `"user-profiles-2026-08-18"`

  - `"user-profiles-2026-09-04"`

  - `"advisor-tool-2026-03-01"`

  - `"managed-agents-2026-04-01"`

  - `"dreaming-2026-04-21"`

  - `"thinking-token-count-2026-05-13"`

  - `"server-side-fallback-2026-06-01"`

  - `"server-side-fallback-2026-07-01"`

  - `"fallback-credit-2026-06-01"`

  - `"fallback-credit-2026-07-01"`

  - `"agent-memory-2026-07-22"`

  - `"mid-conversation-tool-changes-2026-07-01"`

  - `"compact-2026-01-12"`

  - `"computer-use-2025-11-24"`

  - `"mcp-tunnels-2026-06-22"`

  - `"structured-outputs-2025-11-13"`

  - `"task-budgets-2026-03-13"`

  - `"thinking-display-updates-2026-08-18"`

  - `"mid-conversation-output-config-2026-07-01"`

  - `"thinking-binding-controls-2026-08-01"`

  - `"mid-conversation-system-clear-at-2026-08-21"`

  - `"compact-2026-09-04"`

  - `"inline-tools-2026-09-15"`

  - `"mcp-client-2026-09-15"`

  - `"ce-plugins-2026-09-01"`

  - `"spend-limit-reads-2026-09-26"`

  - `"telemetry-destinations-2026-08-11"`

  - `"webhooks-2026-10-07"`

  - `"admin-user-sign-out-2026-10-08"`

  - `"message-threads-2026-08-12"`

  - `"analytics-usage-cost-2026-08-24"`

  - `"experimental-claude-tag-2026-10-21"`

  - `"admin-ip-allowlist-2026-10-22"`

  - `"ce-claude-code-managed-settings-2026-10-06"`

  - `"ce-connectors-2026-09-16"`

  - `"ce-project-tags-2026-10-09"`

  - `"efs-2026-10-01"`

  - `"google-managed-data-controls-2026-09-01"`

  - `"mcp-client-2026-11-21"`

  - `"platform-efs-attestation-2026-11-05"`

  - `"resumption-2026-10-08"`

  - `"thinking-display-titles-2026-12-01"`

  - `"user-profiles-billing-2026-10-01"`

- `"anthropic-workspace-id": optional string`

  Optional header to select the Workspace for this request. The value is a Workspace ID (for example, `wrkspc_011CZkZaBF1tNoB5wlCeusgy`).

  Only needed for credentials that can act on more than one Workspace. A credential that belongs to a specific Workspace may omit it; if sent, it must match that Workspace.

#### Body parameters

- `cmek: optional BetaGoogleManagedCMEKControlParams`

  The customer-managed encryption key control. Leave it out to keep the control as it is. Send `cmek`, `storage`, or both.

  - `BetaGoogleManagedCMEKDisabledParams object`

    Turns the control off and removes every region's key.

    - `type: "disabled"`

  - `BetaGoogleManagedCMEKEnabledParams object`

    Turns the control on, or changes its keys while it is on.

    - `type: "enabled"`

    - `external_key_ids: optional map[string] or null`

      The External Key to use in each region, keyed by region code, such as `us` or `eu`. An External Key ID (`ekey_...`) sets that region's key, `null` removes it, and a region you leave out keeps its key. While the control is on, at least one region must have a key.

- `storage: optional BetaGoogleManagedStorageControlParams`

  The customer-owned storage control. Leave it out to keep the control as it is. Send `cmek`, `storage`, or both.

  - `BetaGoogleManagedStorageDisabledParams object`

    Turns the control off and removes every region's bucket.

    - `type: "disabled"`

  - `BetaGoogleManagedStorageEnabledParams object`

    Turns the control on, or changes its buckets while it is on.

    - `type: "enabled"`

    - `buckets: optional map[BetaGoogleManagedBucketReference]`

      The bucket to use in each region, keyed by region code, such as `us` or `eu`. An object with `project_number` and `bucket_name` sets that region's bucket, `null` removes it, and a region you leave out keeps its bucket. A bucket can serve only one region. While the control is on, at least one region must have a bucket.

      - `bucket_name: string`

        The bucket's Cloud Storage name.

      - `project_number: string`

        The number of the Google Cloud project that holds the bucket, in decimal.
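
The body parameters above can be sketched as helpers that build one request body per kind of change, plus a wrapper that sends it. All function names and sample values are hypothetical. The version, beta, and authorization headers are copied from the GET example on this page, and the `Content-Type` header is an assumption for a JSON body.

```bash
# Hypothetical body builders. Arguments are inserted without JSON
# escaping, so they must not contain quotes or backslashes.

# Set one region's key: cmek_set_body REGION EXTERNAL_KEY_ID
cmek_set_body() {
  printf '{"cmek":{"type":"enabled","external_key_ids":{"%s":"%s"}}}\n' "$1" "$2"
}

# Remove one region's key: cmek_remove_body REGION
cmek_remove_body() {
  printf '{"cmek":{"type":"enabled","external_key_ids":{"%s":null}}}\n' "$1"
}

# Set one region's bucket: storage_set_body REGION PROJECT_NUMBER BUCKET_NAME
storage_set_body() {
  printf '{"storage":{"type":"enabled","buckets":{"%s":{"project_number":"%s","bucket_name":"%s"}}}}\n' \
    "$1" "$2" "$3"
}

# Turn a control off: disable_body cmek|storage
disable_body() {
  printf '{"%s":{"type":"disabled"}}\n' "$1"
}

# Send a body; curl uses POST when -d is given.
# Assumption: the endpoint expects Content-Type application/json.
update_data_controls() {
  curl "https://api.anthropic.com/v1/user_profiles/$USER_PROFILE_ID/providers/google/data_controls" \
    -H 'Content-Type: application/json' \
    -H 'anthropic-version: 2026-10-21' \
    -H 'anthropic-beta: user-profiles-2026-09-04,google-managed-data-controls-2026-09-01' \
    -H "Authorization: Bearer $ANTHROPIC_API_KEY" \
    -d "$1"
}

# Print a sample body (hypothetical project number and bucket name).
storage_set_body "us" "123456789012" "example-bucket"
```

For example, `update_data_controls "$(cmek_remove_body eu)"` would remove only the `eu` key and leave `storage` unchanged, provided another region still has a key. Note that `project_number` is sent as a string, not a number.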

#### Returns

- `BetaGoogleManagedDataControls object`

  A user profile's encryption key and storage bucket settings for Claude on Google Cloud's Agent Platform. Every user profile has one of these objects. You can read and update it, but not create or delete it.

  Keys and buckets are set for each region. A request's region depends on the Google endpoint it is sent to:

  - `us` is the US multi-region endpoint and the regional endpoint of every location whose name starts with `us-`.

  - `eu` is the EU multi-region endpoint and the regional endpoint of every location whose name starts with `europe-`.

  - `sg` is the `asia-southeast1` regional endpoint.

  - `global` is the global endpoint, wherever Google serves the request.

  Anthropic may add regions.

  - `type: "google_managed_data_controls"`

    Object type. Always `google_managed_data_controls`.

  - `bucket_label_value: string`

    The label value that every bucket set up for this profile must have. It never changes.

  - `cmek: BetaGoogleManagedCMEKControl`

    The customer-managed encryption key control: the key in the end customer's Google Cloud KMS that is set for each region.

    - `BetaGoogleManagedCMEKDisabled object`

      The control is off and has no keys.

      - `type: "disabled"`

      - `retired_keys: array of BetaGoogleManagedRetiredKey`

        Keys that a region has retired, earliest `expires_at` first.

        - `expires_at: string`

          When this entry is removed, in RFC 3339 format.

          format: date-time

        - `external_key_id: string`

          The ID of the retired External Key (`ekey_...`).

        - `region: string`

          The code of the region that retired the key.

    - `BetaGoogleManagedCMEKEnabled object`

      The control is on and has a key for at least one region.

      - `type: "enabled"`

      - `external_key_ids: map[string]`

        The ID of the External Key configured for each region (`ekey_...`), keyed by region code. A region with no key is left out.

      - `retired_keys: array of BetaGoogleManagedRetiredKey`

        Keys that a region has retired, earliest `expires_at` first.

        - `expires_at: string`

          When this entry is removed, in RFC 3339 format.

          format: date-time

        - `external_key_id: string`

          The ID of the retired External Key (`ekey_...`).

        - `region: string`

          The code of the region that retired the key.

      - `status: map[BetaGoogleManagedCMEKRegionStatus]`

        Each region's status for the control, keyed by region code. A region that is not offered to your organization may have no entry, and Anthropic may add regions.

        - `BetaGoogleManagedCMEKRegionNotConfigured object`

          No key is set for this region.

          - `type: "not_configured"`

          - `effective_external_key_id: string or null`

            The ID of the External Key that the region applies now (`ekey_...`). While a replacement key is `pending` or `failed`, this is the previous key. `null` when the region applies no key.

        - `BetaGoogleManagedCMEKRegionPending object`

          The region is validating the configured key, or the key has passed validation but the region has not yet started applying it.

          - `type: "pending"`

          - `effective_external_key_id: string or null`

            The ID of the External Key that the region applies now (`ekey_...`). While a replacement key is `pending` or `failed`, this is the previous key. `null` when the region applies no key.

          - `error: string or null`

            Why the latest validation attempt failed. `null` when no attempt has failed.

        - `BetaGoogleManagedCMEKRegionActive object`

          The configured key passed validation, and the region applies it.

          - `type: "active"`

          - `effective_external_key_id: string or null`

            The ID of the External Key that the region applies now (`ekey_...`). While a replacement key is `pending` or `failed`, this is the previous key. `null` when the region applies no key.

          - `error: string or null`

            Why Google Cloud KMS refused the region's latest use of the key. `null` when the region has no refusal to report. A `null` does not mean that the key works.

          - `last_checked_at: string or null`

            When the region last received a successful response from Google Cloud KMS for the key, in RFC 3339 format. `null` when there is none to report.

            format: date-time

          - `validated_at: string`

            When the status last became `active`, in RFC 3339 format.

            format: date-time

        - `BetaGoogleManagedCMEKRegionFailed object`

          The region stopped retrying validation before the configured key passed. To restart validation, send a key for the region again. It can be the same key.

          - `type: "failed"`

          - `effective_external_key_id: string or null`

            The ID of the External Key that the region applies now (`ekey_...`). While a replacement key is `pending` or `failed`, this is the previous key. `null` when the region applies no key.

          - `error: string`

            Why the region cannot use the configured key.

        - `BetaGoogleManagedCMEKRegionSuspended object`

          Anthropic has withdrawn or paused its approval of customer-managed keys for this profile, so the region does not apply the control.

          - `type: "suspended"`

          - `effective_external_key_id: string or null`

            The ID of the External Key that the region applies now (`ekey_...`). While a replacement key is `pending` or `failed`, this is the previous key. `null` when the region applies no key.

  - `storage: BetaGoogleManagedStorageControl`

    The customer-owned storage control: the end customer's Cloud Storage bucket that is set for each region.

    - `BetaGoogleManagedStorageDisabled object`

      The control is off and has no buckets.

      - `type: "disabled"`

      - `retired_buckets: array of BetaGoogleManagedRetiredBucket`

        Buckets that a region has retired, earliest `expires_at` first.

        - `bucket_name: string`

          The bucket's Cloud Storage name.

        - `expires_at: string`

          When this entry is removed, in RFC 3339 format.

          format: date-time

        - `project_number: string`

          The number of the Google Cloud project that holds the bucket, in decimal.

        - `region: string`

          The code of the region that retired the bucket.

    - `BetaGoogleManagedStorageEnabled object`

      The control is on and has a bucket for at least one region.

      - `type: "enabled"`

      - `buckets: map[BetaGoogleManagedStorageBucket]`

        The bucket configured for each region, keyed by region code. A region with no bucket is left out.

        - `bucket_name: string`

          The bucket's Cloud Storage name.

        - `kms_key_name: string or null`

          The resource name of the Cloud KMS key that the bucket uses by default to encrypt objects. `null` until the region has confirmed the bucket, or when the bucket has no default key.

        - `location: string or null`

          The bucket's location, as Cloud Storage reports it. `null` until the region has confirmed the bucket.

        - `project_id: string or null`

          The ID of the project that holds the bucket. `null` until the region has confirmed the bucket.

        - `project_number: string`

          The number of the Google Cloud project that holds the bucket, in decimal.

      - `retired_buckets: array of BetaGoogleManagedRetiredBucket`

        Buckets that a region has retired, earliest `expires_at` first.

        - `bucket_name: string`

          The bucket's Cloud Storage name.

        - `expires_at: string`

          When this entry is removed, in RFC 3339 format.

          format: date-time

        - `project_number: string`

          The number of the Google Cloud project that holds the bucket, in decimal.

        - `region: string`

          The code of the region that retired the bucket.

      - `status: map[BetaGoogleManagedStorageRegionStatus]`

        Each region's status for the control, keyed by region code. A region that is not offered to your organization may have no entry, and Anthropic may add regions.

        - `BetaGoogleManagedStorageRegionNotConfigured object`

          No bucket is set for this region.

          - `type: "not_configured"`

          - `effective_bucket: BetaGoogleManagedBucketReference or null`

            The bucket that the region applies now. While a replacement bucket is `pending` or `failed`, this is the previous bucket. `null` when the region applies no bucket.

            - `bucket_name: string`

              The bucket's Cloud Storage name.

            - `project_number: string`

              The number of the Google Cloud project that holds the bucket, in decimal.

        - `BetaGoogleManagedStorageRegionPending object`

          The region is verifying the configured bucket.

          - `type: "pending"`

          - `effective_bucket: BetaGoogleManagedBucketReference or null`

            The bucket that the region applies now. While a replacement bucket is `pending` or `failed`, this is the previous bucket. `null` when the region applies no bucket.

          - `failed_checks: array of BetaGoogleManagedStorageFailedCheck`

            The checks that the latest reported verification attempt failed. Empty when none has failed.

            - `check: "label_mismatch" or "location_mismatch" or "encryption" or 8 more`

              Which check failed, such as `label_mismatch` or `grant_mismatch`. Anthropic may add values.

              - `"label_mismatch"`

              - `"location_mismatch"`

              - `"encryption"`

              - `"versioning"`

              - `"bucket_settings"`

              - `"lifecycle_rules"`

              - `"deletion_policy"`

              - `"grant_mismatch"`

              - `"kms_key_refused"`

              - `"probe_failed"`

              - `"project_not_verified"`

            - `message: string`

              What failed and, where the end customer can fix it, what to change.

            - `role: "ingest" or "read" or "maintenance" or 2 more or null`

              When the check concerns one of the accounts that Anthropic uses to reach the bucket, the kind of access that account has, such as `ingest`. `null` for any other check. Anthropic may add values.

              - `"ingest"`

              - `"read"`

              - `"maintenance"`

              - `"media_erasure"`

              - `"verify"`

        - `BetaGoogleManagedStorageRegionActive object`

          The configured bucket passed verification, and the region applies it.

          - `type: "active"`

          - `effective_bucket: BetaGoogleManagedBucketReference or null`

            The bucket that the region applies now. While a replacement bucket is `pending` or `failed`, this is the previous bucket. `null` when the region applies no bucket.

          - `failed_checks: array of BetaGoogleManagedStorageFailedCheck`

            The checks that the latest reported daily verification failed. Empty when it passed.

            - `check: "label_mismatch" or "location_mismatch" or "encryption" or 8 more`

              Which check failed, such as `label_mismatch` or `grant_mismatch`. Anthropic may add values.

            - `message: string`

              What failed and, where the end customer can fix it, what to change.

            - `role: "ingest" or "read" or "maintenance" or 2 more or null`

              When the check concerns one of the accounts that Anthropic uses to reach the bucket, the kind of access that account has, such as `ingest`. `null` for any other check. Anthropic may add values.

          - `validated_at: string`

            When the status last became `active`, in RFC 3339 format.

            format: date-time

        - `BetaGoogleManagedStorageRegionFailed object`

          The region stopped retrying verification before the configured bucket passed. To restart verification, send a bucket for the region again; it can be the same bucket.

          - `type: "failed"`

          - `effective_bucket: BetaGoogleManagedBucketReference or null`

            The bucket that the region applies now. While a replacement bucket is `pending` or `failed`, this is the previous bucket. `null` when the region applies no bucket.

          - `failed_checks: array of BetaGoogleManagedStorageFailedCheck`

            The checks that the last reported verification attempt failed.

            - `check: "label_mismatch" or "location_mismatch" or "encryption" or 8 more`

              Which check failed, such as `label_mismatch` or `grant_mismatch`. Anthropic may add values.

            - `message: string`

              What failed and, where the end customer can fix it, what to change.

            - `role: "ingest" or "read" or "maintenance" or 2 more or null`

              When the check concerns one of the accounts that Anthropic uses to reach the bucket, the kind of access that account has, such as `ingest`. `null` for any other check. Anthropic may add values.

        - `BetaGoogleManagedStorageRegionSuspended object`

          Anthropic has withdrawn or paused its approval of customer-owned storage for this profile, so the region does not apply the control.

          - `type: "suspended"`

          - `effective_bucket: BetaGoogleManagedBucketReference or null`

            The bucket that the region applies now. While a replacement bucket is `pending` or `failed`, this is the previous bucket. `null` when the region applies no bucket.

  - `updated_at: string`

    When an update last changed a control, or a region's status last changed, in RFC 3339 format. This value does not change when a region enters or leaves `suspended`, when only `last_checked_at` changes, or when a retired entry is removed.

    format: date-time

  - `user_profile_id: string`

    The ID of the user profile that these controls belong to (`uprof_...`).
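
The storage fields above can be read together to tell which bucket a region is configured with and which one it applies now. The following is a minimal sketch, assuming the `storage` object has `type: "enabled"` and has already been parsed from JSON. The helper `summarize_storage`, its output keys, the bucket names, the project number, and the message text are hypothetical.

```python
from typing import Any


def summarize_storage(storage: dict[str, Any]) -> dict[str, dict[str, Any]]:
    """Hypothetical helper: summarize an enabled storage control per region."""
    summary = {}
    for region, status in storage["status"].items():
        # A region with no bucket is left out of `buckets`.
        configured = storage["buckets"].get(region)
        # During a replacement, this is still the previous bucket (or null).
        effective = status.get("effective_bucket")
        summary[region] = {
            "state": status["type"],
            "configured": configured["bucket_name"] if configured else None,
            "effective": effective["bucket_name"] if effective else None,
            # `not_configured` and `suspended` list no `failed_checks` field.
            # Check names stay plain strings because new values may be added.
            "failed_checks": [c["check"] for c in status.get("failed_checks", [])],
            # A `failed` region has stopped retrying until a bucket is sent again.
            "needs_resend": status["type"] == "failed",
        }
    return summary


# Hypothetical sample data: a replacement bucket is pending in `us`.
sample_storage = {
    "type": "enabled",
    "buckets": {
        "us": {
            "bucket_name": "example-new-bucket",
            "kms_key_name": None,
            "location": None,
            "project_id": None,
            "project_number": "123456789012",
        }
    },
    "retired_buckets": [],
    "status": {
        "us": {
            "type": "pending",
            "effective_bucket": {
                "bucket_name": "example-old-bucket",
                "project_number": "123456789012",
            },
            "failed_checks": [
                {"check": "grant_mismatch", "message": "(placeholder)", "role": "ingest"}
            ],
        },
        "eu": {"type": "not_configured", "effective_bucket": None},
    },
}

for region, info in summarize_storage(sample_storage).items():
    print(region, info)
```

An `active` region can also report failed checks from its daily verification, so the sketch collects `failed_checks` regardless of state. A client that polls for changes would likely read `status` on every poll rather than rely on `updated_at` alone, since `updated_at` does not reflect a region entering or leaving `suspended`.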

#### Example

```bash
# Requires USER_PROFILE_ID and ANTHROPIC_API_KEY; -d makes curl send a POST request.
curl "https://api.anthropic.com/v1/user_profiles/$USER_PROFILE_ID/providers/google/data_controls" \
    -H 'Content-Type: application/json' \
    -H 'anthropic-version: 2026-10-21' \
    -H 'anthropic-beta: user-profiles-2026-09-04,google-managed-data-controls-2026-09-01' \
    -H "Authorization: Bearer $ANTHROPIC_API_KEY" \
    -d '{
          "cmek": {
            "type": "enabled",
            "external_key_ids": {
              "us": "ekey_01SDCCSbTxrXDpWc1phhtcfK"
            }
          }
        }'
```
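
The same request can be sketched with the Python standard library. The URL, headers, and body shape are copied from the curl command; the `POST` method is the one this endpoint uses. The helpers `build_cmek_request` and `send` and their parameter names are hypothetical.

```python
import json
import urllib.request
from typing import Any


def build_cmek_request(
    user_profile_id: str, api_key: str, region: str, external_key_id: str
) -> urllib.request.Request:
    """Hypothetical helper: build the request that enables CMEK for one region."""
    url = (
        "https://api.anthropic.com/v1/user_profiles/"
        f"{user_profile_id}/providers/google/data_controls"
    )
    body = {"cmek": {"type": "enabled", "external_key_ids": {region: external_key_id}}}
    return urllib.request.Request(
        url,
        data=json.dumps(body).encode("utf-8"),
        headers={
            "Content-Type": "application/json",
            "anthropic-version": "2026-10-21",
            "anthropic-beta": (
                "user-profiles-2026-09-04,google-managed-data-controls-2026-09-01"
            ),
            "Authorization": f"Bearer {api_key}",
        },
        method="POST",
    )


def send(request: urllib.request.Request) -> dict[str, Any]:
    """Hypothetical helper: send the request and parse the JSON response body."""
    with urllib.request.urlopen(request) as response:
        return json.load(response)
```

Keeping construction separate from sending makes it possible to inspect the URL, headers, and body before any network call, for example before running `send(build_cmek_request(profile_id, api_key, "us", key_id))`.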

##### Response (200)

```json
{
  "bucket_label_value": "2f6d8c3a-91b4-4e57-8a0c-d5e1f7b3a924",
  "cmek": {
    "retired_keys": [
      {
        "expires_at": "2026-09-29T09:14:03Z",
        "external_key_id": "ekey_01SDCCSbTxrXDpWc1phhtcfK",
        "region": "us"
      }
    ],
    "type": "disabled"
  },
  "storage": {
    "retired_buckets": [],
    "type": "disabled"
  },
  "type": "google_managed_data_controls",
  "updated_at": "2026-08-30T09:14:03Z",
  "user_profile_id": "uprof_011CZkZCu8hGbp5mYRQgUmz9"
}
```
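
Retired keys and buckets carry an `expires_at` timestamp, so a client can work out how long each entry remains listed. The following is a minimal sketch that uses fields from the response above, assuming timestamps in the same `Z`-suffixed form. The helpers `parse_timestamp` and `upcoming_removals` are hypothetical.

```python
from datetime import datetime, timedelta
from typing import Any


def parse_timestamp(value: str) -> datetime:
    """Hypothetical helper: parse a timestamp such as 2026-09-29T09:14:03Z."""
    # Python versions before 3.11 do not accept the trailing "Z" directly.
    return datetime.fromisoformat(value.replace("Z", "+00:00"))


def upcoming_removals(
    controls: dict[str, Any], now: datetime
) -> list[tuple[str, str, timedelta]]:
    """Hypothetical helper: list (region, name, time left), soonest first."""
    keys = controls["cmek"]["retired_keys"]
    buckets = controls["storage"]["retired_buckets"]
    entries = [(k["region"], k["external_key_id"], k["expires_at"]) for k in keys]
    entries += [(b["region"], b["bucket_name"], b["expires_at"]) for b in buckets]
    remaining = [
        (region, name, parse_timestamp(expires) - now)
        for region, name, expires in entries
    ]
    return sorted(remaining, key=lambda entry: entry[2])


# Fields taken from the example response.
controls = {
    "cmek": {
        "retired_keys": [
            {
                "expires_at": "2026-09-29T09:14:03Z",
                "external_key_id": "ekey_01SDCCSbTxrXDpWc1phhtcfK",
                "region": "us",
            }
        ],
        "type": "disabled",
    },
    "storage": {"retired_buckets": [], "type": "disabled"},
    "updated_at": "2026-08-30T09:14:03Z",
}

# Measure from `updated_at` so the result does not depend on the current time.
reference = parse_timestamp(controls["updated_at"])
for region, name, left in upcoming_removals(controls, reference):
    print(region, name, left.days)  # prints: us ekey_01SDCCSbTxrXDpWc1phhtcfK 30
```

In practice, `now` would be a timezone-aware current time such as `datetime.now(timezone.utc)` (with `timezone` imported from `datetime`), because subtracting a naive datetime from an aware one raises a `TypeError`.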