---
title: Providers
url: https://platform.claude.com/docs/en/api/beta/organization/providers
---

# Providers

## Providers › Google › Projects › Data Controls

### Get Google-Managed Project Data Controls

**GET** `/v1/organizations/providers/google/projects/{project_number}/data_controls`

Get a Google Cloud project's encryption keys and storage buckets for Claude on Google Cloud's Agent Platform, with each region's status.

Your organization must have proved that it owns the project.

#### Path parameters

- `project_number: string`

  The Google Cloud project's number, such as `123456789012`, not its project ID.
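Because a project ID is easy to pass by mistake, a client can check the value before it builds the request URL. This is a minimal sketch, assuming a project number is a non-empty string of decimal digits. The helper name `data_controls_url` is hypothetical.

```bash
# Hypothetical helper: print the data_controls URL for a project number.
data_controls_url() {
  # Assumption: a project number contains only decimal digits, so an empty
  # value or any non-digit character (as in most project IDs) is rejected.
  case "$1" in
    '' | *[!0-9]*)
      echo "expected a project number, got: $1" >&2
      return 1
      ;;
  esac
  printf 'https://api.anthropic.com/v1/organizations/providers/google/projects/%s/data_controls\n' "$1"
}

data_controls_url 123456789012
```

If you only know the project ID, `gcloud projects describe PROJECT_ID --format='value(projectNumber)'` prints the number.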

#### Headers

- `"anthropic-version": optional string`

  The version of the Claude API you want to use.

  Read more about [versioning and our version history](https://platform.claude.com/docs/en/api/versioning?sdk=http).

- `"anthropic-beta": array of AnthropicBeta`

  This endpoint is in beta: requests must send `google-managed-data-controls-2026-09-01` in this header.

  - `string`

  - `"computer-use-2024-10-22"`

  - `"computer-use-2025-01-24"`

  - `"output-128k-2025-02-19"`

  - `"mcp-client-2025-04-04"`

  - `"mcp-client-2025-11-20"`

  - `"dev-full-thinking-2025-05-14"`

  - `"interleaved-thinking-2025-05-14"`

  - `"code-execution-2025-05-22"`

  - `"context-1m-2025-08-07"`

  - `"context-management-2025-06-27"`

  - `"model-context-window-exceeded-2025-08-26"`

  - `"fast-mode-2026-02-01"`

  - `"output-300k-2026-03-24"`

  - `"user-profiles-2026-03-24"`

  - `"user-profiles-2026-08-18"`

  - `"user-profiles-2026-09-04"`

  - `"advisor-tool-2026-03-01"`

  - `"managed-agents-2026-04-01"`

  - `"dreaming-2026-04-21"`

  - `"thinking-token-count-2026-05-13"`

  - `"server-side-fallback-2026-06-01"`

  - `"server-side-fallback-2026-07-01"`

  - `"fallback-credit-2026-06-01"`

  - `"fallback-credit-2026-07-01"`

  - `"agent-memory-2026-07-22"`

  - `"mid-conversation-tool-changes-2026-07-01"`

  - `"compact-2026-01-12"`

  - `"computer-use-2025-11-24"`

  - `"mcp-tunnels-2026-06-22"`

  - `"structured-outputs-2025-11-13"`

  - `"task-budgets-2026-03-13"`

  - `"thinking-display-updates-2026-08-18"`

  - `"mid-conversation-output-config-2026-07-01"`

  - `"thinking-binding-controls-2026-08-01"`

  - `"mid-conversation-system-clear-at-2026-08-21"`

  - `"compact-2026-09-04"`

  - `"inline-tools-2026-09-15"`

  - `"mcp-client-2026-09-15"`

  - `"ce-plugins-2026-09-01"`

  - `"spend-limit-reads-2026-09-26"`

  - `"telemetry-destinations-2026-08-11"`

  - `"webhooks-2026-10-07"`

  - `"admin-user-sign-out-2026-10-08"`

  - `"message-threads-2026-08-12"`

  - `"analytics-usage-cost-2026-08-24"`

  - `"experimental-claude-tag-2026-10-21"`

  - `"admin-ip-allowlist-2026-10-22"`

  - `"ce-claude-code-managed-settings-2026-10-06"`

  - `"ce-connectors-2026-09-16"`

  - `"ce-project-tags-2026-10-09"`

  - `"efs-2026-10-01"`

  - `"google-managed-data-controls-2026-09-01"`

  - `"mcp-client-2026-11-21"`

  - `"platform-efs-attestation-2026-11-05"`

  - `"resumption-2026-10-08"`

  - `"thinking-display-titles-2026-12-01"`

  - `"user-profiles-billing-2026-10-01"`
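The header is an array, but the required beta must always be in it. This sketch builds the header line, assuming that several beta names can be sent as one comma-separated value. The helper name `beta_header` is hypothetical.

```bash
# Hypothetical helper: print an anthropic-beta header line that always
# starts with the beta this endpoint requires.
beta_header() {
  required='google-managed-data-controls-2026-09-01'
  value=$required
  for extra in "$@"; do
    # Skip the required beta if the caller passed it again.
    if [ "$extra" != "$required" ]; then
      # Assumption: multiple betas are joined with commas in one header.
      value="$value,$extra"
    fi
  done
  printf 'anthropic-beta: %s\n' "$value"
}

beta_header
# prints: anthropic-beta: google-managed-data-controls-2026-09-01
```

The output can be passed straight to curl, as in `-H "$(beta_header)"`.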

#### Returns

- `BetaGoogleManagedProjectDataControls object`

  A Google Cloud project's encryption key and storage bucket settings for Claude on Google Cloud's Agent Platform. Your organization has one of these objects for each Google Cloud project that it has proved it owns. You can read and update the object, but you cannot create or delete it.

  Keys and buckets are set per region. A request's region depends on the Google endpoint it is sent to. `us` covers the US multi-region endpoint and the regional endpoint of every location whose name starts with `us-`. `eu` covers the EU multi-region endpoint and the regional endpoint of every location whose name starts with `europe-`. `sg` covers the `asia-southeast1` regional endpoint. `global` covers the global endpoint, wherever Google serves the request. Anthropic may add regions.

  - `type: "google_managed_project_data_controls"`

    Object type. Always `google_managed_project_data_controls`.

    default: google_managed_project_data_controls

  - `cmek: BetaGoogleManagedProjectCMEKControl`

    The customer-managed encryption key control: the Google Cloud KMS key that you set for each region. It covers the project's requests that name no user profile, and those that name a user profile with no key of its own for the project.

    - `BetaGoogleManagedProjectCMEKDisabled object`

      The control is off and has no keys.

      - `type: "disabled"`

        default: disabled

      - `retired_keys: array of BetaGoogleManagedProjectRetiredKey`

        Keys that a region has retired, earliest `expires_at` first.

        - `expires_at: string`

          When this entry is removed, in RFC 3339 format.

          format: date-time

        - `external_key_id: string`

          The ID of the retired External Key (`ekey_...`).

        - `region: string`

          The code of the region that retired the key.

    - `BetaGoogleManagedProjectCMEKEnabled object`

      The control is on and has a key for at least one region.

      - `type: "enabled"`

        default: enabled

      - `external_key_ids: map[string]`

        The ID of the External Key configured for each region (`ekey_...`), keyed by region code. A region with no key is left out.

      - `retired_keys: array of BetaGoogleManagedProjectRetiredKey`

        Keys that a region has retired, earliest `expires_at` first.

        - `expires_at: string`

          When this entry is removed, in RFC 3339 format.

          format: date-time

        - `external_key_id: string`

          The ID of the retired External Key (`ekey_...`).

        - `region: string`

          The code of the region that retired the key.

      - `status: map[BetaGoogleManagedProjectCMEKRegionStatus]`

        Each region's status for the control, keyed by region code. A region that is not offered to your organization may have no entry. Anthropic may add regions.

        - `BetaGoogleManagedProjectCMEKRegionNotConfigured object`

          No key is set for this region.

          - `type: "not_configured"`

            default: not_configured

          - `effective_external_key_id: string or null`

            The ID of the External Key that the region applies now (`ekey_...`). While a replacement key is `pending` or `failed`, this is the previous key. `null` when the region applies no key.

        - `BetaGoogleManagedProjectCMEKRegionPending object`

          The region is validating the configured key, or the key has passed validation and the region has not started to apply it.

          - `type: "pending"`

            default: pending

          - `effective_external_key_id: string or null`

            The ID of the External Key that the region applies now (`ekey_...`). While a replacement key is `pending` or `failed`, this is the previous key. `null` when the region applies no key.

          - `error: string or null`

            Why the latest validation attempt failed. `null` when no attempt has failed.

        - `BetaGoogleManagedProjectCMEKRegionActive object`

          The configured key passed validation, and the region applies it.

          - `type: "active"`

            default: active

          - `effective_external_key_id: string or null`

            The ID of the External Key that the region applies now (`ekey_...`). While a replacement key is `pending` or `failed`, this is the previous key. `null` when the region applies no key.

          - `error: string or null`

            Why Google Cloud KMS refused the region's latest use of the key. `null` when the region has no refusal to report. A `null` does not mean that the key works.

          - `last_checked_at: string or null`

            When the region last received a successful response from Google Cloud KMS for the key, in RFC 3339 format. `null` when it has none to report.

            format: date-time

          - `validated_at: string`

            When the status last became `active`, in RFC 3339 format.

            format: date-time

        - `BetaGoogleManagedProjectCMEKRegionFailed object`

          The region stopped retrying validation before the configured key passed. To restart validation, send the region a key again. It can be the same key.

          - `type: "failed"`

            default: failed

          - `effective_external_key_id: string or null`

            The ID of the External Key that the region applies now (`ekey_...`). While a replacement key is `pending` or `failed`, this is the previous key. `null` when the region applies no key.

          - `error: string`

            Why the region cannot use the configured key.

        - `BetaGoogleManagedProjectCMEKRegionSuspended object`

          Anthropic has withdrawn or paused its approval of customer-managed keys for this project, so the region does not apply the control.

          - `type: "suspended"`

            default: suspended

          - `effective_external_key_id: string or null`

            The ID of the External Key that the region applies now (`ekey_...`). While a replacement key is `pending` or `failed`, this is the previous key. `null` when the region applies no key.

  - `project_number: string`

    The number of the Google Cloud project that these controls belong to, in decimal.

  - `storage: BetaGoogleManagedProjectStorageControl`

    The customer-owned storage control: the Cloud Storage bucket that you set for each region. It covers the project's requests that name no user profile, and those that name a user profile with no bucket of its own for the project.

    - `BetaGoogleManagedProjectStorageDisabled object`

      The control is off and has no buckets.

      - `type: "disabled"`

        default: disabled

      - `retired_buckets: array of BetaGoogleManagedProjectRetiredBucket`

        Buckets that a region has retired, earliest `expires_at` first.

        - `bucket_name: string`

          The bucket's Cloud Storage name.

        - `expires_at: string`

          When this entry is removed, in RFC 3339 format.

          format: date-time

        - `project_number: string`

          The number of the Google Cloud project that holds the bucket, in decimal.

        - `region: string`

          The code of the region that retired the bucket.

    - `BetaGoogleManagedProjectStorageEnabled object`

      The control is on and has a bucket for at least one region.

      - `type: "enabled"`

        default: enabled

      - `buckets: map[BetaGoogleManagedProjectStorageBucket]`

        The bucket configured for each region, keyed by region code. A region with no bucket is left out.

        - `bucket_name: string`

          The bucket's Cloud Storage name.

        - `kms_key_name: string or null`

          The resource name of the Cloud KMS key that the bucket uses by default to encrypt objects. `null` until the region has confirmed the bucket, and also when the bucket has no default key.

        - `location: string or null`

          The bucket's location, as Cloud Storage reports it. `null` until the region has confirmed the bucket.

        - `project_id: string or null`

          The ID of the project that holds the bucket. `null` until the region has confirmed the bucket.

        - `project_number: string`

          The number of the Google Cloud project that holds the bucket, in decimal.

      - `retired_buckets: array of BetaGoogleManagedProjectRetiredBucket`

        Buckets that a region has retired, earliest `expires_at` first.

        - `bucket_name: string`

          The bucket's Cloud Storage name.

        - `expires_at: string`

          When this entry is removed, in RFC 3339 format.

          format: date-time

        - `project_number: string`

          The number of the Google Cloud project that holds the bucket, in decimal.

        - `region: string`

          The code of the region that retired the bucket.

      - `status: map[BetaGoogleManagedProjectStorageRegionStatus]`

        Each region's status for the control, keyed by region code. A region that is not offered to your organization may have no entry. Anthropic may add regions.

        - `BetaGoogleManagedProjectStorageRegionNotConfigured object`

          No bucket is set for this region.

          - `type: "not_configured"`

            default: not_configured

          - `effective_bucket: BetaGoogleManagedProjectEffectiveBucket or null`

            The bucket that the region applies now. While a replacement bucket is `pending` or `failed`, this is the previous bucket. `null` when the region applies no bucket.

            - `bucket_name: string`

              The bucket's Cloud Storage name.

            - `project_number: string`

              The number of the Google Cloud project that holds the bucket, in decimal.

        - `BetaGoogleManagedProjectStorageRegionPending object`

          The region is verifying the configured bucket.

          - `type: "pending"`

            default: pending

          - `effective_bucket: BetaGoogleManagedProjectEffectiveBucket or null`

            The bucket that the region applies now. While a replacement bucket is `pending` or `failed`, this is the previous bucket. `null` when the region applies no bucket.

          - `failed_checks: array of BetaGoogleManagedProjectStorageFailedCheck`

            The checks that the latest reported verification attempt failed. Empty when none has failed.

            - `check: "bucket_settings" or "deletion_policy" or "encryption" or 8 more`

              Which check failed, such as `label_mismatch` or `grant_mismatch`. Anthropic may add values.

              - `"bucket_settings"`

              - `"deletion_policy"`

              - `"encryption"`

              - `"grant_mismatch"`

              - `"kms_key_refused"`

              - `"label_mismatch"`

              - `"lifecycle_rules"`

              - `"location_mismatch"`

              - `"probe_failed"`

              - `"project_not_verified"`

              - `"versioning"`

            - `message: string`

              What failed and, where you can fix it, what to change.

            - `role: "ingest" or "maintenance" or "media_erasure" or 2 more or null`

              For a check that concerns one of the accounts Anthropic uses to reach the bucket, the kind of access that account has, such as `ingest`. `null` for any other check. Anthropic may add values.

              - `"ingest"`

              - `"maintenance"`

              - `"media_erasure"`

              - `"read"`

              - `"verify"`

        - `BetaGoogleManagedProjectStorageRegionActive object`

          The configured bucket passed verification, and the region applies it.

          - `type: "active"`

            default: active

          - `effective_bucket: BetaGoogleManagedProjectEffectiveBucket or null`

            The bucket that the region applies now. While a replacement bucket is `pending` or `failed`, this is the previous bucket. `null` when the region applies no bucket.

          - `failed_checks: array of BetaGoogleManagedProjectStorageFailedCheck`

            The checks that the latest reported daily verification failed. Empty when it passed.

            - `check: "bucket_settings" or "deletion_policy" or "encryption" or 8 more`

              Which check failed, such as `label_mismatch` or `grant_mismatch`. Anthropic may add values.

            - `message: string`

              What failed and, where you can fix it, what to change.

            - `role: "ingest" or "maintenance" or "media_erasure" or 2 more or null`

              For a check that concerns one of the accounts Anthropic uses to reach the bucket, the kind of access that account has, such as `ingest`. `null` for any other check. Anthropic may add values.

          - `validated_at: string`

            When the status last became `active`, in RFC 3339 format.

            format: date-time

        - `BetaGoogleManagedProjectStorageRegionFailed object`

          The region stopped retrying verification before the configured bucket passed. To restart verification, send the region a bucket again. It can be the same bucket.

          - `type: "failed"`

            default: failed

          - `effective_bucket: BetaGoogleManagedProjectEffectiveBucket or null`

            The bucket that the region applies now. While a replacement bucket is `pending` or `failed`, this is the previous bucket. `null` when the region applies no bucket.

          - `failed_checks: array of BetaGoogleManagedProjectStorageFailedCheck`

            The checks that the last reported verification attempt failed.

            - `check: "bucket_settings" or "deletion_policy" or "encryption" or 8 more`

              Which check failed, such as `label_mismatch` or `grant_mismatch`. Anthropic may add values.

            - `message: string`

              What failed and, where you can fix it, what to change.

            - `role: "ingest" or "maintenance" or "media_erasure" or 2 more or null`

              For a check that concerns one of the accounts Anthropic uses to reach the bucket, the kind of access that account has, such as `ingest`. `null` for any other check. Anthropic may add values.

        - `BetaGoogleManagedProjectStorageRegionSuspended object`

          Anthropic has withdrawn or paused its approval of customer-owned storage for this project, so the region does not apply the control.

          - `type: "suspended"`

            default: suspended

          - `effective_bucket: BetaGoogleManagedProjectEffectiveBucket or null`

            The bucket that the region applies now. While a replacement bucket is `pending` or `failed`, this is the previous bucket. `null` when the region applies no bucket.

  - `updated_at: string`

    When an update last changed a control, or a region's status last changed, in RFC 3339 format. This value does not change when a region enters or leaves `suspended`, when only `last_checked_at` changes, or when a retired entry is removed.

    format: date-time
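The endpoint-to-region rules in the object description can be sketched as a lookup. This sketch assumes that the US multi-region, EU multi-region, and global endpoints are identified by the strings `us`, `eu`, and `global`. The helper name `region_for_location` is hypothetical.

```bash
# Hypothetical helper: print the region code whose key and bucket apply to
# a request sent to the given Google location.
region_for_location() {
  # Assumption: the multi-region and global endpoints are passed in as the
  # strings "us", "eu" and "global".
  case "$1" in
    us | us-*) echo us ;;
    eu | europe-*) echo eu ;;
    asia-southeast1) echo sg ;;
    global) echo global ;;
    *)
      # Anthropic may add regions, so report an unknown location
      # instead of guessing a region for it.
      echo "no documented region for location: $1" >&2
      return 1
      ;;
  esac
}

region_for_location europe-west1   # prints: eu
region_for_location asia-southeast1   # prints: sg
```

The printed code is the key to look up in `external_key_ids`, `buckets`, and `status`.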

#### Example

```bash
# Set PROJECT_NUMBER (the project number, not the project ID) and ANTHROPIC_API_KEY first.
curl "https://api.anthropic.com/v1/organizations/providers/google/projects/$PROJECT_NUMBER/data_controls" \
    -H 'anthropic-version: 2026-10-21' \
    -H 'anthropic-beta: google-managed-data-controls-2026-09-01' \
    -H "Authorization: Bearer $ANTHROPIC_API_KEY"
```
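A region stays `pending` while it checks a new key or bucket, so a script may want to repeat this request until the status changes. This is a minimal sketch, assuming `jq` is installed. The helper name `wait_for_region`, the `absent` label, the 20-second interval, and the 30-attempt limit are illustrative choices, not values the API specifies.

```bash
# Hypothetical helper: poll until one region of a control leaves "pending".
# Usage: wait_for_region <cmek|storage> <region code>
wait_for_region() {
  control=$1
  region=$2
  attempts=0
  # Assumption: 30 attempts, 20 seconds apart, is an arbitrary budget.
  while [ "$attempts" -lt 30 ]; do
    body=$(curl -sS --fail \
      "https://api.anthropic.com/v1/organizations/providers/google/projects/$PROJECT_NUMBER/data_controls" \
      -H 'anthropic-version: 2026-10-21' \
      -H 'anthropic-beta: google-managed-data-controls-2026-09-01' \
      -H "Authorization: Bearer $ANTHROPIC_API_KEY") || return 1
    # A disabled control has no status map, and a region may have no entry;
    # both cases are reported with the made-up label "absent".
    state=$(printf '%s' "$body" |
      jq -r --arg c "$control" --arg r "$region" '.[$c].status[$r].type // "absent"') || return 1
    if [ "$state" != pending ]; then
      echo "$state"
      return 0
    fi
    attempts=$((attempts + 1))
    sleep 20
  done
  # The budget ran out while the region was still pending.
  echo pending
  return 1
}
```

For example, `wait_for_region cmek us` prints the first status other than `pending`. Check that it is `active`, because `failed` and `suspended` also end the wait.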

##### Response (200)

```json
{
  "cmek": {
    "retired_keys": [
      {
        "expires_at": "2019-12-27T18:11:19.117Z",
        "external_key_id": "ekey_01SDCCSbTxrXDpWc1phhtcfK",
        "region": "us"
      }
    ],
    "type": "disabled"
  },
  "project_number": "123456789012",
  "storage": {
    "retired_buckets": [
      {
        "bucket_name": "bucket_name",
        "expires_at": "2019-12-27T18:11:19.117Z",
        "project_number": "project_number",
        "region": "us"
      }
    ],
    "type": "disabled"
  },
  "type": "google_managed_project_data_controls",
  "updated_at": "2019-12-27T18:11:19.117Z"
}
```
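Each control's shape depends on its `type`, and only some storage statuses carry `failed_checks`, so a reader of this response has to branch on both. This sketch summarizes a response with `jq`, which it assumes is installed. The helper names and the output format are hypothetical.

```bash
# Hypothetical helper: read a response on stdin and print one line per
# control and region. A control that is not enabled has no status map,
# so it gets a single line with "-" in place of a region.
region_statuses() {
  jq -r '
    ("cmek", "storage") as $control
    | .[$control]
    | if .type == "enabled" then
        .status | to_entries[] | "\($control) \(.key) \(.value.type)"
      else
        "\($control) - \(.type)"
      end
  '
}

# Hypothetical helper: read a response on stdin and print each failed
# storage check. Statuses without failed_checks are treated as empty,
# and a null role is printed as "-".
failed_storage_checks() {
  jq -r '
    .storage
    | select(.type == "enabled")
    | .status | to_entries[]
    | .key as $region
    | (.value.failed_checks // [])[]
    | "\($region) \(.check) \(.role // "-"): \(.message)"
  '
}
```

With the sample response on standard input, `region_statuses` prints `cmek - disabled` and `storage - disabled`. Both helpers print `check`, `role`, and region values as received, so values that Anthropic adds later pass through unchanged.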

### Update Google-Managed Project Data Controls

**POST** `/v1/organizations/providers/google/projects/{project_number}/data_controls`

Turn a control on or off, or change the key or bucket set for a region. Controls and regions that you leave out stay as they are.

Your organization must have proved that it owns the project. Only one organization at a time can have controls turned on for a project.

**Requires a credential that identifies a user or a service account**: an OAuth access token with the `org:admin` scope, or an organization-scoped API key that belongs to a user or service account whose organization role can update these controls. The `admin`, `owner`, and `primary_owner` roles can update them. A request made with an Admin API key returns a `403` error.
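A minimal sketch of sending an update and surfacing the credential error, assuming the same headers as the GET example plus a JSON content type, and assuming that any `2xx` status means success. The helper name `update_data_controls` is hypothetical.

```bash
# Hypothetical helper: POST a JSON body and save the response to a file.
# Usage: update_data_controls <json body> <output file>
update_data_controls() {
  # --data makes curl send a POST; -w prints the HTTP status code.
  # Assumption: the body is sent with content-type application/json.
  http_code=$(curl -sS -o "$2" -w '%{http_code}' \
    "https://api.anthropic.com/v1/organizations/providers/google/projects/$PROJECT_NUMBER/data_controls" \
    -H 'content-type: application/json' \
    -H 'anthropic-version: 2026-10-21' \
    -H 'anthropic-beta: google-managed-data-controls-2026-09-01' \
    -H "Authorization: Bearer $ANTHROPIC_API_KEY" \
    --data "$1") || return 1
  case "$http_code" in
    2??) return 0 ;; # Assumption: any 2xx status is a success.
    403)
      # An Admin API key is one documented cause of a 403.
      echo "403: check that the credential identifies a user or service account" >&2
      return 1
      ;;
    *)
      echo "unexpected status $http_code, see $2" >&2
      return 1
      ;;
  esac
}
```

For example, `update_data_controls '{"storage":{"type":"disabled"}}' response.json` turns the storage control off and leaves `cmek` as it is.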

#### Path parameters

- `project_number: string`

  The Google Cloud project's number, such as `123456789012`, not its project ID.

#### Headers

- `"anthropic-version": optional string`

  The version of the Claude API you want to use.

  Read more about [versioning and our version history](https://platform.claude.com/docs/en/api/versioning?sdk=http).

- `"anthropic-beta": array of AnthropicBeta`

  This endpoint is in beta: requests must send `google-managed-data-controls-2026-09-01` in this header.

  - `string`

  - `"computer-use-2024-10-22"`

  - `"computer-use-2025-01-24"`

  - `"output-128k-2025-02-19"`

  - `"mcp-client-2025-04-04"`

  - `"mcp-client-2025-11-20"`

  - `"dev-full-thinking-2025-05-14"`

  - `"interleaved-thinking-2025-05-14"`

  - `"code-execution-2025-05-22"`

  - `"context-1m-2025-08-07"`

  - `"context-management-2025-06-27"`

  - `"model-context-window-exceeded-2025-08-26"`

  - `"fast-mode-2026-02-01"`

  - `"output-300k-2026-03-24"`

  - `"user-profiles-2026-03-24"`

  - `"user-profiles-2026-08-18"`

  - `"user-profiles-2026-09-04"`

  - `"advisor-tool-2026-03-01"`

  - `"managed-agents-2026-04-01"`

  - `"dreaming-2026-04-21"`

  - `"thinking-token-count-2026-05-13"`

  - `"server-side-fallback-2026-06-01"`

  - `"server-side-fallback-2026-07-01"`

  - `"fallback-credit-2026-06-01"`

  - `"fallback-credit-2026-07-01"`

  - `"agent-memory-2026-07-22"`

  - `"mid-conversation-tool-changes-2026-07-01"`

  - `"compact-2026-01-12"`

  - `"computer-use-2025-11-24"`

  - `"mcp-tunnels-2026-06-22"`

  - `"structured-outputs-2025-11-13"`

  - `"task-budgets-2026-03-13"`

  - `"thinking-display-updates-2026-08-18"`

  - `"mid-conversation-output-config-2026-07-01"`

  - `"thinking-binding-controls-2026-08-01"`

  - `"mid-conversation-system-clear-at-2026-08-21"`

  - `"compact-2026-09-04"`

  - `"inline-tools-2026-09-15"`

  - `"mcp-client-2026-09-15"`

  - `"ce-plugins-2026-09-01"`

  - `"spend-limit-reads-2026-09-26"`

  - `"telemetry-destinations-2026-08-11"`

  - `"webhooks-2026-10-07"`

  - `"admin-user-sign-out-2026-10-08"`

  - `"message-threads-2026-08-12"`

  - `"analytics-usage-cost-2026-08-24"`

  - `"experimental-claude-tag-2026-10-21"`

  - `"admin-ip-allowlist-2026-10-22"`

  - `"ce-claude-code-managed-settings-2026-10-06"`

  - `"ce-connectors-2026-09-16"`

  - `"ce-project-tags-2026-10-09"`

  - `"efs-2026-10-01"`

  - `"google-managed-data-controls-2026-09-01"`

  - `"mcp-client-2026-11-21"`

  - `"platform-efs-attestation-2026-11-05"`

  - `"resumption-2026-10-08"`

  - `"thinking-display-titles-2026-12-01"`

  - `"user-profiles-billing-2026-10-01"`

#### Body parameters

- `cmek: optional BetaGoogleManagedProjectCMEKControlParams`

  The customer-managed encryption key control. Leave it out to keep the control as it is. Send `cmek`, `storage`, or both.

  - `BetaGoogleManagedProjectCMEKDisabledParams object`

    Turns the control off and removes every region's key.

    - `type: "disabled"`

  - `BetaGoogleManagedProjectCMEKEnabledParams object`

    Turns the control on, or changes its keys while it is on.

    - `type: "enabled"`

    - `external_key_ids: optional map[string]`

      The External Key to use in each region, keyed by region code, such as `us` or `eu`. An External Key ID (`ekey_...`) sets that region's key, `null` removes it, and a region you leave out keeps its key. While the control is on, at least one region must have a key.

- `storage: optional BetaGoogleManagedProjectStorageControlParams`

  The customer-owned storage control. Leave it out to keep the control as it is. Send `cmek`, `storage`, or both.

  - `BetaGoogleManagedProjectStorageDisabledParams object`

    Turns the control off and removes every region's bucket.

    - `type: "disabled"`

  - `BetaGoogleManagedProjectStorageEnabledParams object`

    Turns the control on, or changes its buckets while it is on.

    - `type: "enabled"`

    - `buckets: optional map[BetaGoogleManagedProjectBucketReference]`

      The bucket to use in each region, keyed by region code, such as `us` or `eu`. An object with `project_number` and `bucket_name` sets that region's bucket, `null` removes it, and a region you leave out keeps its bucket. A bucket can serve only one region. While the control is on, at least one region must have a bucket.

      - `bucket_name: string`

        The bucket's Cloud Storage name.

      - `project_number: string`

        The number of the Google Cloud project that holds the bucket, in decimal.
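The set, remove, and disable cases above each map to a small request body. This sketch prints those bodies, assuming the arguments contain no quotes or backslashes, because it does no JSON escaping. The helper names and the bucket name `example-bucket` are hypothetical.

```bash
# Hypothetical helpers that print request bodies.
# Assumption: arguments need no JSON escaping.

# Set one region's key; regions left out keep theirs.
set_key_body() {
  printf '{"cmek":{"type":"enabled","external_key_ids":{"%s":"%s"}}}\n' "$1" "$2"
}

# Remove one region's key with null; another region must still have a key.
remove_key_body() {
  printf '{"cmek":{"type":"enabled","external_key_ids":{"%s":null}}}\n' "$1"
}

# Set one region's bucket from a project number and a bucket name.
set_bucket_body() {
  printf '{"storage":{"type":"enabled","buckets":{"%s":{"project_number":"%s","bucket_name":"%s"}}}}\n' "$1" "$2" "$3"
}

# Turn a control ("cmek" or "storage") off for every region.
disable_body() {
  printf '{"%s":{"type":"disabled"}}\n' "$1"
}

remove_key_body eu
# prints: {"cmek":{"type":"enabled","external_key_ids":{"eu":null}}}
set_bucket_body us 123456789012 example-bucket   # example-bucket is a placeholder
```

To remove the last remaining key or bucket, send `"type": "disabled"` rather than `null`, because an enabled control must keep at least one region configured.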

#### Returns

- `BetaGoogleManagedProjectDataControls object`

  A Google Cloud project's encryption key and storage bucket settings for Claude on Google Cloud's Agent Platform. Your organization has one of these objects for each Google Cloud project that it has proved it owns. You can read and update the object, but you cannot create or delete it.

  Keys and buckets are set per region. A request's region depends on the Google endpoint it is sent to. `us` covers the US multi-region endpoint and the regional endpoint of every location whose name starts with `us-`. `eu` covers the EU multi-region endpoint and the regional endpoint of every location whose name starts with `europe-`. `sg` covers the `asia-southeast1` regional endpoint. `global` covers the global endpoint, wherever Google serves the request. Anthropic may add regions.

  - `type: "google_managed_project_data_controls"`

    Object type. Always `google_managed_project_data_controls`.

    default: google_managed_project_data_controls

  - `cmek: BetaGoogleManagedProjectCMEKControl`

    The customer-managed encryption key control: the Google Cloud KMS key that you set for each region. It covers the project's requests that name no user profile, and those that name a user profile with no key of its own for the project.

    - `BetaGoogleManagedProjectCMEKDisabled object`

      The control is off and has no keys.

      - `type: "disabled"`

        default: disabled

      - `retired_keys: array of BetaGoogleManagedProjectRetiredKey`

        Keys that a region has retired, earliest `expires_at` first.

        - `expires_at: string`

          When this entry is removed, in RFC 3339 format.

          format: date-time

        - `external_key_id: string`

          The ID of the retired External Key (`ekey_...`).

        - `region: string`

          The code of the region that retired the key.

    - `BetaGoogleManagedProjectCMEKEnabled object`

      The control is on and has a key for at least one region.

      - `type: "enabled"`

        default: enabled

      - `external_key_ids: map[string]`

        The ID of the External Key configured for each region (`ekey_...`), keyed by region code. A region with no key is left out.

      - `retired_keys: array of BetaGoogleManagedProjectRetiredKey`

        Keys that a region has retired, earliest `expires_at` first.

        - `expires_at: string`

          When this entry is removed, in RFC 3339 format.

          format: date-time

        - `external_key_id: string`

          The ID of the retired External Key (`ekey_...`).

        - `region: string`

          The code of the region that retired the key.

      - `status: map[BetaGoogleManagedProjectCMEKRegionStatus]`

        Each region's status for the control, keyed by region code. A region that is not offered to your organization may have no entry. Anthropic may add regions.

        - `BetaGoogleManagedProjectCMEKRegionNotConfigured object`

          No key is set for this region.

          - `type: "not_configured"`

            default: not_configured

          - `effective_external_key_id: string or null`

            The ID of the External Key that the region applies now (`ekey_...`). While a replacement key is `pending` or `failed`, this is the previous key. `null` when the region applies no key.

        - `BetaGoogleManagedProjectCMEKRegionPending object`

          The region is validating the configured key, or the key has passed validation and the region has not started to apply it.

          - `type: "pending"`

            default: pending

          - `effective_external_key_id: string or null`

            The ID of the External Key that the region applies now (`ekey_...`). While a replacement key is `pending` or `failed`, this is the previous key. `null` when the region applies no key.

          - `error: string or null`

            Why the latest validation attempt failed. `null` when no attempt has failed.

        - `BetaGoogleManagedProjectCMEKRegionActive object`

          The configured key passed validation, and the region applies it.

          - `type: "active"`

            default: active

          - `effective_external_key_id: string or null`

            The ID of the External Key that the region applies now (`ekey_...`). While a replacement key is `pending` or `failed`, this is the previous key. `null` when the region applies no key.

          - `error: string or null`

            Why Google Cloud KMS refused the region's latest use of the key. `null` when the region has no refusal to report. A `null` does not mean that the key works.

          - `last_checked_at: string or null`

            When the region last received a successful response from Google Cloud KMS for the key, in RFC 3339 format. `null` when it has none to report.

            format: date-time

          - `validated_at: string`

            When the status last became `active`, in RFC 3339 format.

            format: date-time

        - `BetaGoogleManagedProjectCMEKRegionFailed object`

          The region stopped retrying validation before the configured key passed. To restart validation, send the region a key again. It can be the same key.

          - `type: "failed"`

            default: failed

          - `effective_external_key_id: string or null`

            The ID of the External Key that the region applies now (`ekey_...`). While a replacement key is `pending` or `failed`, this is the previous key. `null` when the region applies no key.

          - `error: string`

            Why the region cannot use the configured key.

        - `BetaGoogleManagedProjectCMEKRegionSuspended object`

          Anthropic has withdrawn or paused its approval of customer-managed keys for this project, so the region does not apply the control.

          - `type: "suspended"`

            default: suspended

          - `effective_external_key_id: string or null`

            The ID of the External Key that the region applies now (`ekey_...`). While a replacement key is `pending` or `failed`, this is the previous key. `null` when the region applies no key.

  - `project_number: string`

    The number of the Google Cloud project that these controls belong to, in decimal.

  - `storage: BetaGoogleManagedProjectStorageControl`

    The customer-owned storage control: the Cloud Storage bucket that you set for each region. It covers the project's requests that name no user profile, and those that name a user profile with no bucket of its own for the project.

    - `BetaGoogleManagedProjectStorageDisabled object`

      The control is off and has no buckets.

      - `type: "disabled"`

        default: disabled

      - `retired_buckets: array of BetaGoogleManagedProjectRetiredBucket`

        Buckets that a region has retired, earliest `expires_at` first.

        - `bucket_name: string`

          The bucket's Cloud Storage name.

        - `expires_at: string`

          When this entry is removed, in RFC 3339 format.

          format: date-time

        - `project_number: string`

          The number of the Google Cloud project that holds the bucket, in decimal.

        - `region: string`

          The code of the region that retired the bucket.

    - `BetaGoogleManagedProjectStorageEnabled object`

      The control is on and has a bucket for at least one region.

      - `type: "enabled"`

        default: enabled

      - `buckets: map[BetaGoogleManagedProjectStorageBucket]`

        The bucket configured for each region, keyed by region code. A region with no bucket is left out.

        - `bucket_name: string`

          The bucket's Cloud Storage name.

        - `kms_key_name: string or null`

          The resource name of the Cloud KMS key that the bucket uses by default to encrypt objects. `null` until the region has confirmed the bucket, and also when the bucket has no default key.

        - `location: string or null`

          The bucket's location, as Cloud Storage reports it. `null` until the region has confirmed the bucket.

        - `project_id: string or null`

          The ID of the project that holds the bucket. `null` until the region has confirmed the bucket.

        - `project_number: string`

          The number of the Google Cloud project that holds the bucket, in decimal.

      - `retired_buckets: array of BetaGoogleManagedProjectRetiredBucket`

        Buckets that a region has retired, earliest `expires_at` first.

        - `bucket_name: string`

          The bucket's Cloud Storage name.

        - `expires_at: string`

          When this entry is removed, in RFC 3339 format.

          format: date-time

        - `project_number: string`

          The number of the Google Cloud project that holds the bucket, in decimal.

        - `region: string`

          The code of the region that retired the bucket.

      - `status: map[BetaGoogleManagedProjectStorageRegionStatus]`

        Each region's status for the control, keyed by region code. A region that your organization is not offered may have no entry, and Anthropic may add regions.

        - `BetaGoogleManagedProjectStorageRegionNotConfigured object`

          No bucket is set for this region.

          - `type: "not_configured"`

            default: not_configured

          - `effective_bucket: BetaGoogleManagedProjectEffectiveBucket or null`

            The bucket that the region applies now. While a replacement bucket is `pending` or `failed`, this is the previous bucket. `null` when the region applies no bucket.

            - `bucket_name: string`

              The bucket's Cloud Storage name.

            - `project_number: string`

              The number of the Google Cloud project that holds the bucket, in decimal.

        - `BetaGoogleManagedProjectStorageRegionPending object`

          The region is verifying the configured bucket.

          - `type: "pending"`

            default: pending

          - `effective_bucket: BetaGoogleManagedProjectEffectiveBucket or null`

            The bucket that the region applies now. While a replacement bucket is `pending` or `failed`, this is the previous bucket. `null` when the region applies no bucket.

          - `failed_checks: array of BetaGoogleManagedProjectStorageFailedCheck`

            The checks that the latest reported verification attempt failed. Empty when none has failed.

            - `check: "bucket_settings" or "deletion_policy" or "encryption" or 8 more`

              Which check failed, such as `label_mismatch` or `grant_mismatch`. Anthropic may add values.

              - `"bucket_settings"`

              - `"deletion_policy"`

              - `"encryption"`

              - `"grant_mismatch"`

              - `"kms_key_refused"`

              - `"label_mismatch"`

              - `"lifecycle_rules"`

              - `"location_mismatch"`

              - `"probe_failed"`

              - `"project_not_verified"`

              - `"versioning"`

            - `message: string`

              What failed and, where you can fix it, what to change.

            - `role: "ingest" or "maintenance" or "media_erasure" or 2 more or null`

              For a check about one of the accounts that Anthropic uses to reach the bucket, the kind of access that account has, such as `ingest`. `null` for any other check. Anthropic may add values.

              - `"ingest"`

              - `"maintenance"`

              - `"media_erasure"`

              - `"read"`

              - `"verify"`

        - `BetaGoogleManagedProjectStorageRegionActive object`

          The configured bucket passed verification, and the region applies it.

          - `type: "active"`

            default: active

          - `effective_bucket: BetaGoogleManagedProjectEffectiveBucket or null`

            The bucket that the region applies now. While a replacement bucket is `pending` or `failed`, this is the previous bucket. `null` when the region applies no bucket.

          - `failed_checks: array of BetaGoogleManagedProjectStorageFailedCheck`

            The checks that the latest reported daily verification failed. Empty when it passed.

            - `check: "bucket_settings" or "deletion_policy" or "encryption" or 8 more`

              Which check failed, such as `label_mismatch` or `grant_mismatch`. Anthropic may add values.

            - `message: string`

              What failed and, where you can fix it, what to change.

            - `role: "ingest" or "maintenance" or "media_erasure" or 2 more or null`

              For a check about one of the accounts that Anthropic uses to reach the bucket, the kind of access that account has, such as `ingest`. `null` for any other check. Anthropic may add values.

          - `validated_at: string`

            When the status last became `active`, in RFC 3339 format.

            format: date-time

        - `BetaGoogleManagedProjectStorageRegionFailed object`

          The region stopped retrying verification before the configured bucket passed. To restart verification, send a bucket for the region again; it can be the same bucket.

          - `type: "failed"`

            default: failed

          - `effective_bucket: BetaGoogleManagedProjectEffectiveBucket or null`

            The bucket that the region applies now. While a replacement bucket is `pending` or `failed`, this is the previous bucket. `null` when the region applies no bucket.

          - `failed_checks: array of BetaGoogleManagedProjectStorageFailedCheck`

            The checks that the last reported verification attempt failed.

            - `check: "bucket_settings" or "deletion_policy" or "encryption" or 8 more`

              Which check failed, such as `label_mismatch` or `grant_mismatch`. Anthropic may add values.

            - `message: string`

              What failed and, where you can fix it, what to change.

            - `role: "ingest" or "maintenance" or "media_erasure" or 2 more or null`

              For a check about one of the accounts that Anthropic uses to reach the bucket, the kind of access that account has, such as `ingest`. `null` for any other check. Anthropic may add values.

        - `BetaGoogleManagedProjectStorageRegionSuspended object`

          Anthropic has withdrawn or paused its approval of customer-owned storage for this project, so the region does not apply the control.

          - `type: "suspended"`

            default: suspended

          - `effective_bucket: BetaGoogleManagedProjectEffectiveBucket or null`

            The bucket that the region applies now. While a replacement bucket is `pending` or `failed`, this is the previous bucket. `null` when the region applies no bucket.

  - `updated_at: string`

    When an update last changed a control, or a region's status last changed, in RFC 3339 format. Three events do not change this value: a region's status moving to or from `suspended`, a change to `last_checked_at` alone, and the removal of a retired entry.

    format: date-time
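
The `storage` object and its region statuses are distinguished by `type`, and the bucket a region applies can differ from the one configured for it. The following minimal sketch reads those fields from a parsed response. The helper name `summarize_storage`, the bucket names, and the `message` text are hypothetical; the field names come from the schema above.

```python
def summarize_storage(storage: dict) -> dict:
    """Hypothetical helper: return a one-line summary for each region."""
    if storage["type"] != "enabled":
        return {}  # The `disabled` variant has no `status` map.

    summary = {}
    for region, status in storage["status"].items():
        # `effective_bucket` is what the region applies now, or null.
        bucket = status["effective_bucket"]
        applied = bucket["bucket_name"] if bucket else "no bucket"
        line = f"{status['type']}, applies {applied}"

        # Only `pending`, `active` and `failed` list `failed_checks`.
        checks = [item["check"] for item in status.get("failed_checks", [])]
        if checks:
            line += ", failed: " + ", ".join(checks)
        summary[region] = line
    return summary


# Illustrative values (assumption): a replacement bucket is still being verified.
example_storage = {
    "type": "enabled",
    "buckets": {
        "us": {
            "bucket_name": "new-bucket",
            "kms_key_name": None,
            "location": None,
            "project_id": None,
            "project_number": "123456789012",
        }
    },
    "retired_buckets": [],
    "status": {
        "us": {
            "type": "pending",
            "effective_bucket": {
                "bucket_name": "old-bucket",
                "project_number": "123456789012",
            },
            "failed_checks": [
                {"check": "grant_mismatch", "message": "example message", "role": "ingest"}
            ],
        }
    },
}

print(summarize_storage(example_storage))
# {'us': 'pending, applies old-bucket, failed: grant_mismatch'}
```

The sketch treats region codes and `check` values as plain strings rather than a fixed set, because Anthropic may add regions and values.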

#### Errors

Any method can also return the general [HTTP errors](https://platform.claude.com/docs/en/api/errors?sdk=http).

Each code below is the value of `error.details.error_code` in the response body.

- `cmek_not_approved` (HTTP status 400)

  Anthropic has not approved customer-managed encryption keys for the organization, project or user profile this request applies to, or has paused or withdrawn its approval. If you did not expect this, contact Anthropic.

- `external_key_not_found` (HTTP status 400)

  The organization has no active External Key with this ID. The message names the field.

- `external_key_provider_mismatch` (HTTP status 400)

  The External Key is held by a key management service that this endpoint does not accept. The message names the field and the service that the endpoint accepts.

- `gcp_project_not_verified` (HTTP status 400)

  The organization has not proved that it owns the Google Cloud project that holds the key or bucket. The message names the field.

- `key_profile_mismatch` (HTTP status 400)

  After this request, the External Key and the Workspace would not have the same user profile. A key and its Workspace must have the same user profile, or both have none.

- `organization_not_eligible` (HTTP status 400)

  The feature is not offered to this organization. The error's `message` either names the kind of organization or says to contact your Anthropic account team.

- `region_not_supported` (HTTP status 400)

  The request names a region code that the control does not accept from this organization. The message names the field.

- `storage_not_approved` (HTTP status 400)

  Anthropic has not approved keeping data in a customer-owned storage bucket for the organization, project or user profile this request applies to, or has paused or withdrawn its approval. If you did not expect this, contact Anthropic.

- `sandbox_egress_restricted` (HTTP status 403)

  The request came from a Claude sandbox with restricted network access, and such a sandbox is not allowed to make this request. Send it from outside the sandbox, or from a sandbox with unrestricted network access.

- `gcp_project_controlled_by_another_organization` (HTTP status 409)

  Another organization has data controls turned on for this Google Cloud project, or turned them off recently. The message says how long to wait.

- `storage_in_use` (HTTP status 409)

  The bucket is already in use, or was in use recently. Name a different bucket.

- `authorization_check_unavailable` (HTTP status 503)

  One of the organization's approvals from Anthropic could not be read at the time of the request, so nothing was changed. Retry the request, waiting for the `Retry-After` delay first if the response gives one.
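
A client can branch on `error.details.error_code` to decide whether to retry. This minimal sketch retries only on `authorization_check_unavailable`. The helper name `retry_delay` and the 5-second fallback are assumptions, as is reading `Retry-After` as a whole number of seconds.

```python
from typing import Optional


def retry_delay(body: dict, headers: dict, default_seconds: float = 5.0) -> Optional[float]:
    """Hypothetical helper: seconds to wait before retrying, or None for no retry."""
    # Assumption: general HTTP errors may carry no `details` object.
    details = body.get("error", {}).get("details") or {}
    if details.get("error_code") != "authorization_check_unavailable":
        return None

    # HTTP header names are case-insensitive.
    lowered = {name.lower(): value for name, value in headers.items()}
    value = lowered.get("retry-after", "").strip()

    # Assumption: a delay in whole seconds; anything else uses the fallback.
    return float(value) if value.isdigit() else default_seconds


# Illustrative body, reduced to the field this sketch reads.
unavailable = {"error": {"details": {"error_code": "authorization_check_unavailable"}}}

print(retry_delay(unavailable, {"Retry-After": "30"}))  # 30.0
print(retry_delay(unavailable, {}))  # 5.0
```

For every other code the sketch returns `None`, leaving the caller to read the error's `message` before sending the request again.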

#### Example

```bash
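# Set PROJECT_NUMBER and ANTHROPIC_API_KEY in the environment first.
# The -d option makes curl send a POST request.
curl "https://api.anthropic.com/v1/organizations/providers/google/projects/$PROJECT_NUMBER/data_controls" \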
    -H 'Content-Type: application/json' \
    -H 'anthropic-version: 2026-10-21' \
    -H 'anthropic-beta: google-managed-data-controls-2026-09-01' \
    -H "Authorization: Bearer $ANTHROPIC_API_KEY" \
    -d '{}'
```
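
The same request can be sketched with the Python standard library. The URL, headers, and empty JSON body mirror the curl command; the helper names `build_request` and `send`, the placeholder key, and the 30-second timeout are assumptions.

```python
import json
import urllib.request


def build_request(project_number: str, api_key: str, body: dict) -> urllib.request.Request:
    """Hypothetical helper: build the request that the curl command sends."""
    url = (
        "https://api.anthropic.com/v1/organizations/providers/google/"
        f"projects/{project_number}/data_controls"
    )
    headers = {
        "Content-Type": "application/json",
        "anthropic-version": "2026-10-21",
        "anthropic-beta": "google-managed-data-controls-2026-09-01",
        "Authorization": f"Bearer {api_key}",
    }
    # Supplying `data` makes urllib use POST, as `-d` does for curl.
    return urllib.request.Request(url, data=json.dumps(body).encode(), headers=headers)


def send(request: urllib.request.Request) -> dict:
    """Hypothetical helper: send the request and parse the JSON response."""
    # Assumption: 30 seconds is an acceptable timeout.
    with urllib.request.urlopen(request, timeout=30) as response:
        return json.load(response)


# Builds the request only; nothing is sent until `send(request)` is called.
request = build_request("123456789012", "placeholder-key", {})
print(request.get_method())  # POST
```

On a 4xx or 5xx status, `urlopen` raises `urllib.error.HTTPError`, whose body can be read to get the error code.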

##### Response (200)

```json
{
  "cmek": {
    "retired_keys": [
      {
        "expires_at": "2019-12-27T18:11:19.117Z",
        "external_key_id": "ekey_01SDCCSbTxrXDpWc1phhtcfK",
        "region": "us"
      }
    ],
    "type": "disabled"
  },
  "project_number": "123456789012",
  "storage": {
    "retired_buckets": [
      {
        "bucket_name": "bucket_name",
        "expires_at": "2019-12-27T18:11:19.117Z",
        "project_number": "project_number",
        "region": "us"
      }
    ],
    "type": "disabled"
  },
  "type": "google_managed_project_data_controls",
  "updated_at": "2019-12-27T18:11:19.117Z"
}
```
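
Retired keys and retired buckets each carry an RFC 3339 `expires_at`. This minimal sketch merges both lists from a parsed response and orders them by that time. The helper names `parse_time` and `retired_entries` are hypothetical, and the sample reuses values from the response above.

```python
from datetime import datetime


def parse_time(value: str) -> datetime:
    """Hypothetical helper: parse a timestamp such as 2019-12-27T18:11:19.117Z."""
    # Python versions before 3.11 do not accept a trailing "Z" in fromisoformat.
    return datetime.fromisoformat(value.replace("Z", "+00:00"))


def retired_entries(controls: dict) -> list:
    """Hypothetical helper: (expires_at, region, name) tuples, earliest first."""
    entries = []
    # Assumption: a missing list is treated as empty.
    for key in controls["cmek"].get("retired_keys", []):
        entries.append((parse_time(key["expires_at"]), key["region"], key["external_key_id"]))
    for bucket in controls["storage"].get("retired_buckets", []):
        entries.append((parse_time(bucket["expires_at"]), bucket["region"], bucket["bucket_name"]))
    return sorted(entries, key=lambda entry: entry[0])


# Reduced to the fields this sketch reads.
controls = {
    "cmek": {
        "retired_keys": [
            {
                "expires_at": "2019-12-27T18:11:19.117Z",
                "external_key_id": "ekey_01SDCCSbTxrXDpWc1phhtcfK",
                "region": "us",
            }
        ]
    },
    "storage": {
        "retired_buckets": [
            {
                "bucket_name": "bucket_name",
                "expires_at": "2019-12-27T18:11:19.117Z",
                "region": "us",
            }
        ]
    },
}

for expires_at, region, name in retired_entries(controls):
    print(expires_at.isoformat(), region, name)
```

Parsing to timezone-aware `datetime` values keeps the ordering correct even if two timestamps use different UTC offsets.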