---
title: Rate Limits
url: https://platform.claude.com/docs/en/api/beta/organization/workspaces/rate_limits
---

# Rate Limits

## List Workspace Rate Limits

**GET** `/v1/organizations/workspaces/{workspace_id}/rate_limits`

List a workspace's rate limits.

By default, returns only the groups and limiter types that have a
workspace-level override. With `include_inherited=true`, returns every
group that the workspace can see and that has organization-level limits.
Each such entry lists both the values the workspace inherits from the
organization and its own overrides, and each value's `source` field
identifies it as inherited or overridden.

When `limit` is omitted, every matching entry is returned in a single
page; when `limit` truncates the result, follow `next_page` to fetch
the remaining entries.
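
The cursor loop can be sketched as a small shell function. This is a minimal sketch, assuming `curl` and `jq` are installed and `WORKSPACE_ID` and `ANTHROPIC_API_KEY` are set; the name `list_rate_limits` and the page size of 100 are illustrative choices.

```bash
# Hypothetical helper: print every entry as one JSON object per line.
list_rate_limits() {
  local page="" body
  while :; do
    # -G moves the data fields into the query string.
    # `page` is sent only once a previous response has supplied a cursor.
    body=$(curl -sS --fail -G \
      "https://api.anthropic.com/v1/organizations/workspaces/$WORKSPACE_ID/rate_limits" \
      -H 'anthropic-version: 2026-10-21' \
      -H "Authorization: Bearer $ANTHROPIC_API_KEY" \
      --data-urlencode 'limit=100' \
      ${page:+--data-urlencode "page=$page"}) || return 1

    printf '%s' "$body" | jq -c '.data[]'

    # A null next_page becomes an empty string, which ends the loop.
    page=$(printf '%s' "$body" | jq -r '.next_page // empty')
    [ -n "$page" ] || break
  done
}
```

The cursor is opaque, so the sketch passes it back unchanged and URL-encoded rather than parsing it.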

### Path parameters

- `workspace_id: string`

  The ID of the workspace.

### Query parameters

- `group_type: optional "batch" or "files" or "model_group" or 3 more`

  Filter by group type.

  - `"batch"`

  - `"files"`

  - `"model_group"`

  - `"skills"`

  - `"token_count"`

  - `"web_search"`

- `include_inherited: optional boolean`

  Also list the limiter values the workspace inherits from the organization, including groups with no workspace-level override.

  default: false

- `limit: optional number`

  Maximum number of items to return per page. Ranges from `1` to `1000`.

  When omitted, every remaining entry is returned in a single page and `next_page` is `null`.

  minimum: 1, maximum: 1000

- `page: optional string`

  Opaque cursor from a previous response's `next_page`.
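
As a rough illustration of combining these parameters, the following sketch requests one group type together with its inherited values. It assumes `WORKSPACE_ID` and `ANTHROPIC_API_KEY` are set; `list_group_limits` is a hypothetical name.

```bash
# Hypothetical helper: list one group type, including inherited values.
# $1 is a group_type value such as model_group or batch.
list_group_limits() {
  # `limit` is omitted, so all matching entries arrive in a single page.
  curl -sS --fail -G \
    "https://api.anthropic.com/v1/organizations/workspaces/$WORKSPACE_ID/rate_limits" \
    -H 'anthropic-version: 2026-10-21' \
    -H "Authorization: Bearer $ANTHROPIC_API_KEY" \
    --data-urlencode "group_type=$1" \
    --data-urlencode 'include_inherited=true'
}
```

For example, `list_group_limits model_group` requests only the model-group entries.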

### Headers

- `"anthropic-version": optional string`

  The version of the Claude API you want to use.

  For details, see [versioning and version history](https://platform.claude.com/docs/en/api/versioning?sdk=http).

### Returns

- `data: array of BetaWorkspaceRateLimit`

  Rate-limit entries for the workspace. By default, there is one entry per group with at least one override. With `include_inherited` set to `true`, there is one entry per group that the workspace can see and that has organization-level limits.

  - `type: "workspace_rate_limit"`

    Object type. Always `workspace_rate_limit` for workspace rate-limit entries.

    default: workspace_rate_limit

  - `group: BetaOrganizationRateLimitModelGroup or BetaOrganizationRateLimitBatchGroup or BetaOrganizationRateLimitTokenCountGroup or 3 more`

    The rate-limit group this entry's limits apply to.

    - `BetaOrganizationRateLimitModelGroup object`

      - `type: "model_group"`

        Always `model_group`: a family of models.

        default: model_group

      - `id: string`

        Opaque identifier of the rate-limit group (for example, `rlg_01VPTCmyiu5ZLsWkcxYG2pY8`). It is the same in every organization and never changes, unlike the entry's own identifier, which differs per organization.

      - `display_name: string`

        Human-readable name of the model group (for example, `Claude Sonnet 4.x`). For display only; it may change.

    - `BetaOrganizationRateLimitBatchGroup object`

      - `type: "batch"`

        Always `batch`: the Message Batches API.

        default: batch

      - `id: string`

        Opaque identifier of the rate-limit group (for example, `rlg_01VPTCmyiu5ZLsWkcxYG2pY8`). It is the same in every organization and never changes, unlike the entry's own identifier, which differs per organization.

    - `BetaOrganizationRateLimitTokenCountGroup object`

      - `type: "token_count"`

        Always `token_count`: the Token Count API.

        default: token_count

      - `id: string`

        Opaque identifier of the rate-limit group (for example, `rlg_01VPTCmyiu5ZLsWkcxYG2pY8`). It is the same in every organization and never changes, unlike the entry's own identifier, which differs per organization.

    - `BetaOrganizationRateLimitFilesGroup object`

      - `type: "files"`

        Always `files`: the Files API.

        default: files

      - `id: string`

        Opaque identifier of the rate-limit group (for example, `rlg_01VPTCmyiu5ZLsWkcxYG2pY8`). It is the same in every organization and never changes, unlike the entry's own identifier, which differs per organization.

    - `BetaOrganizationRateLimitSkillsGroup object`

      - `type: "skills"`

        Always `skills`: the Skills API.

        default: skills

      - `id: string`

        Opaque identifier of the rate-limit group (for example, `rlg_01VPTCmyiu5ZLsWkcxYG2pY8`). It is the same in every organization and never changes, unlike the entry's own identifier, which differs per organization.

    - `BetaOrganizationRateLimitWebSearchGroup object`

      - `type: "web_search"`

        Always `web_search`: the Messages API web search tool.

        default: web_search

      - `id: string`

        Opaque identifier of the rate-limit group (for example, `rlg_01VPTCmyiu5ZLsWkcxYG2pY8`). It is the same in every organization and never changes, unlike the entry's own identifier, which differs per organization.

  - `limits: array of BetaWorkspaceRateLimitValue`

    The workspace's limiter values for this group. By default, only the limiter types with a workspace-level override are listed. With `include_inherited` set to `true`, the limiter types the workspace inherits from the organization are also listed, and `source` marks where each value comes from.

    - `type: string`

      The limiter type (for example, `requests_per_minute` or `input_tokens_per_minute_cache_aware`).

    - `org_limit: number or null`

      The organization-level value for the same limiter type, for reference. `null` when the organization has no limit configured for this limiter type.

    - `source: BetaWorkspaceRateLimitWorkspaceSource or BetaWorkspaceRateLimitOrganizationSource`

      Where `value` comes from. `organization` values are listed only when `include_inherited` is `true`, and then `value` equals `org_limit`.

      - `BetaWorkspaceRateLimitWorkspaceSource object`

        - `type: "workspace"`

          Always `workspace`: a workspace-level override is stored.

          default: workspace

      - `BetaWorkspaceRateLimitOrganizationSource object`

        - `type: "organization"`

          Always `organization`: no workspace-level override is stored, so the organization's value applies.

          default: organization

    - `value: number`

      The workspace's value for this limiter type: the workspace-level override when `source.type` is `workspace`, otherwise the organization's value.

  - `models: array of string or null`

    Model names this entry's limits apply to, including aliases. `null` when `group.type` is not `"model_group"`. The list covers the models this workspace has access to, so it can differ between workspaces.

  - `rate_limit_id: string`

    The `id` of the organization's rate-limit entry that this entry applies to.

  - `workspace_id: string`

    The ID of the workspace this entry applies to.

- `next_page: string or null`

  Opaque cursor for the next page of results, or `null` when no entries remain beyond this response.
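
Because each entry nests its limiter values under `limits`, a flat view can be easier to scan. One possible sketch, assuming `jq` is installed, prints one tab-separated row per limiter value; the name `summarize_limits` and the `none` placeholder are illustrative.

```bash
# Hypothetical helper: read a list response on stdin and print rows of
# group, limiter type, source, value, and organization limit.
summarize_limits() {
  jq -r '
    .data[]
    # Only model groups have display_name; other groups fall back to type.
    | (.group.display_name // .group.type) as $group
    | .limits[]
    # A null org_limit is shown as the placeholder "none".
    | [$group, .type, .source.type, .value, (.org_limit // "none")]
    | @tsv
  '
}
```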

### Example

```bash
curl "https://api.anthropic.com/v1/organizations/workspaces/$WORKSPACE_ID/rate_limits" \
    -H 'anthropic-version: 2026-10-21' \
    -H "Authorization: Bearer $ANTHROPIC_API_KEY"
```

#### Response (200)

```json
{
  "data": [
    {
      "group": {
        "id": "id",
        "display_name": "display_name",
        "type": "model_group"
      },
      "limits": [
        {
          "org_limit": 0,
          "source": {
            "type": "workspace"
          },
          "type": "type",
          "value": 0
        }
      ],
      "models": [
        "string"
      ],
      "rate_limit_id": "rate_limit_id",
      "type": "workspace_rate_limit",
      "workspace_id": "workspace_id"
    }
  ],
  "next_page": "next_page"
}
```

### Example (Claude Platform on AWS)

```bash
curl "https://aws-external-anthropic.$AWS_REGION.api.aws/v1/organizations/workspaces/$WORKSPACE_ID/rate_limits" \
    -H 'anthropic-version: 2026-10-21' \
    --aws-sigv4 "aws:amz:$AWS_REGION:aws-external-anthropic" \
    --user "$AWS_ACCESS_KEY_ID:$AWS_SECRET_ACCESS_KEY" \
    -H "x-amz-security-token: $AWS_SESSION_TOKEN" \
    -H "anthropic-workspace-id: $ANTHROPIC_AWS_WORKSPACE_ID"
```

### Example (Google Cloud, Anthropic managed)

```bash
curl "https://claude.googleapis.com/v1/projects/$ANTHROPIC_GOOGLE_CLOUD_PROJECT/locations/global/claudeOrganization/invoke/v1/organizations/workspaces/$WORKSPACE_ID/rate_limits" \
    -H 'anthropic-version: 2026-10-21' \
    -H "Authorization: Bearer $(gcloud auth application-default print-access-token)"
```

## Set Workspace Rate Limits

**POST** `/v1/organizations/workspaces/{workspace_id}/rate_limits/{rate_limit_id}`

Set or clear rate-limit overrides for one rate-limit group in a workspace.

Only the limiter types named in `limits` change: an integer `value` sets
that type's override and `null` clears it. Types not named keep their
current value. A value above the organization's own limit is stored, but
the organization limit still applies, so the lower of the two is
enforced.
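
The lower-of-two rule for a single limiter type can be sketched as follows. The name `enforced_limit` and the numbers are illustrative.

```bash
# Hypothetical helper: print the limit enforced for one limiter type.
# $1 = workspace override (integer or null), $2 = organization limit (integer).
enforced_limit() {
  local override=$1 org=$2
  if [ "$override" = null ]; then
    echo "$org"        # no override: the organization limit applies
  elif [ "$override" -lt "$org" ]; then
    echo "$override"   # override is lower
  else
    echo "$org"        # override is stored but capped by the organization
  fi
}

enforced_limit 1000 4000   # prints 1000
enforced_limit 5000 4000   # prints 4000
enforced_limit null 4000   # prints 4000
```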

Returns the targeted group's entry with this request applied, in the same
shape as an item of `data` from
`GET /v1/organizations/workspaces/{workspace_id}/rate_limits`.
Changes take effect within about an hour.

### Path parameters

- `workspace_id: string`

  The ID of the workspace.

- `rate_limit_id: string`

  The `id` of the organization's rate-limit entry to set overrides for.
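
The entry's `id` differs per organization while `group.id` is the same everywhere, so a script can store the group ID and resolve the entry ID at run time. A minimal sketch, assuming `curl` and `jq` are installed and `WORKSPACE_ID` and `ANTHROPIC_API_KEY` are set; `find_rate_limit_id` is a hypothetical name.

```bash
# Hypothetical helper: print the rate_limit_id for the group whose id is $1.
find_rate_limit_id() {
  local body
  # include_inherited=true also returns groups that have no override yet.
  body=$(curl -sS --fail -G \
    "https://api.anthropic.com/v1/organizations/workspaces/$WORKSPACE_ID/rate_limits" \
    -H 'anthropic-version: 2026-10-21' \
    -H "Authorization: Bearer $ANTHROPIC_API_KEY" \
    --data-urlencode 'include_inherited=true') || return 1

  # -e makes jq exit non-zero when no entry matches.
  printf '%s' "$body" |
    jq -er --arg gid "$1" '.data[] | select(.group.id == $gid) | .rate_limit_id'
}
```

For example, `RATE_LIMIT_ID=$(find_rate_limit_id "$GROUP_ID")` fills in the path parameter, where `GROUP_ID` is a placeholder for a known `group.id`.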

### Headers

- `"anthropic-version": optional string`

  The version of the Claude API you want to use.

  For details, see [versioning and version history](https://platform.claude.com/docs/en/api/versioning?sdk=http).

### Body parameters

- `limits: array of BetaWorkspaceRateLimitUpdateValue`

  Limits to set or clear. Limiter types not included in the array are unchanged.

  minItems: 1, maxItems: 16

  - `type: BetaWorkspaceRateLimitType`

    Rate limiter type. `input_tokens_per_minute` counts every input token, including cache reads. `input_tokens_per_minute_cache_aware` does not count cache reads; on current models, the organization's input-token limit usually has this type. A workspace limit of either type applies alongside the organization's limit, not in place of it. Because cache reads count toward an `input_tokens_per_minute` limit, a workspace limit of that type can reject requests that read mostly from the cache even while the organization's limit still has room.

    - `"fast_itpmca"`

    - `"fast_otpm"`

    - `"input_tokens_per_minute"`

    - `"input_tokens_per_minute_cache_aware"`

    - `"output_tokens_per_minute"`

    - `"requests_per_minute"`

    - `"tokens_per_day"`

    - `"tokens_per_minute"`

    - `"tool_uses_per_second"`

  - `value: number or null`

    New limit value, as an integer. Set to `null` to clear the workspace override and fall back to the organization limit.

    minimum: 0, maximum: 9007199254740991
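
A single request can set one limiter type and clear another. The following is a sketch, assuming `WORKSPACE_ID`, `RATE_LIMIT_ID`, and `ANTHROPIC_API_KEY` are set and that the targeted group uses both limiter types; `set_rpm_clear_otpm` is a hypothetical name.

```bash
# Hypothetical helper: set requests_per_minute to $1 and clear the
# output_tokens_per_minute override. Other limiter types are left unchanged.
set_rpm_clear_otpm() {
  local body
  # %d makes printf fail when $1 is not an integer.
  body=$(printf '{"limits":[{"type":"requests_per_minute","value":%d},{"type":"output_tokens_per_minute","value":null}]}' "$1") || return 1

  # -d makes curl send a POST request.
  curl -sS --fail \
    "https://api.anthropic.com/v1/organizations/workspaces/$WORKSPACE_ID/rate_limits/$RATE_LIMIT_ID" \
    -H 'Content-Type: application/json' \
    -H 'anthropic-version: 2026-10-21' \
    -H "Authorization: Bearer $ANTHROPIC_API_KEY" \
    -d "$body"
}
```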

### Returns

- `BetaWorkspaceRateLimit object`

  - `type: "workspace_rate_limit"`

    Object type. Always `workspace_rate_limit` for workspace rate-limit entries.

    default: workspace_rate_limit

  - `group: BetaOrganizationRateLimitModelGroup or BetaOrganizationRateLimitBatchGroup or BetaOrganizationRateLimitTokenCountGroup or 3 more`

    The rate-limit group this entry's limits apply to.

    - `BetaOrganizationRateLimitModelGroup object`

      - `type: "model_group"`

        Always `model_group`: a family of models.

        default: model_group

      - `id: string`

        Opaque identifier of the rate-limit group (for example, `rlg_01VPTCmyiu5ZLsWkcxYG2pY8`). It is the same in every organization and never changes, unlike the entry's own identifier, which differs per organization.

      - `display_name: string`

        Human-readable name of the model group (for example, `Claude Sonnet 4.x`). For display only; it may change.

    - `BetaOrganizationRateLimitBatchGroup object`

      - `type: "batch"`

        Always `batch`: the Message Batches API.

        default: batch

      - `id: string`

        Opaque identifier of the rate-limit group (for example, `rlg_01VPTCmyiu5ZLsWkcxYG2pY8`). It is the same in every organization and never changes, unlike the entry's own identifier, which differs per organization.

    - `BetaOrganizationRateLimitTokenCountGroup object`

      - `type: "token_count"`

        Always `token_count`: the Token Count API.

        default: token_count

      - `id: string`

        Opaque identifier of the rate-limit group (for example, `rlg_01VPTCmyiu5ZLsWkcxYG2pY8`). It is the same in every organization and never changes, unlike the entry's own identifier, which differs per organization.

    - `BetaOrganizationRateLimitFilesGroup object`

      - `type: "files"`

        Always `files`: the Files API.

        default: files

      - `id: string`

        Opaque identifier of the rate-limit group (for example, `rlg_01VPTCmyiu5ZLsWkcxYG2pY8`). It is the same in every organization and never changes, unlike the entry's own identifier, which differs per organization.

    - `BetaOrganizationRateLimitSkillsGroup object`

      - `type: "skills"`

        Always `skills`: the Skills API.

        default: skills

      - `id: string`

        Opaque identifier of the rate-limit group (for example, `rlg_01VPTCmyiu5ZLsWkcxYG2pY8`). It is the same in every organization and never changes, unlike the entry's own identifier, which differs per organization.

    - `BetaOrganizationRateLimitWebSearchGroup object`

      - `type: "web_search"`

        Always `web_search`: the Messages API web search tool.

        default: web_search

      - `id: string`

        Opaque identifier of the rate-limit group (for example, `rlg_01VPTCmyiu5ZLsWkcxYG2pY8`). It is the same in every organization and never changes, unlike the entry's own identifier, which differs per organization.

  - `limits: array of BetaWorkspaceRateLimitValue`

    The workspace's limiter values for this group. By default, only the limiter types with a workspace-level override are listed. With `include_inherited` set to `true`, the limiter types the workspace inherits from the organization are also listed, and `source` marks where each value comes from.

    - `type: string`

      The limiter type (for example, `requests_per_minute` or `input_tokens_per_minute_cache_aware`).

    - `org_limit: number or null`

      The organization-level value for the same limiter type, for reference. `null` when the organization has no limit configured for this limiter type.

    - `source: BetaWorkspaceRateLimitWorkspaceSource or BetaWorkspaceRateLimitOrganizationSource`

      Where `value` comes from. `organization` values are listed only when `include_inherited` is `true`, and then `value` equals `org_limit`.

      - `BetaWorkspaceRateLimitWorkspaceSource object`

        - `type: "workspace"`

          Always `workspace`: a workspace-level override is stored.

          default: workspace

      - `BetaWorkspaceRateLimitOrganizationSource object`

        - `type: "organization"`

          Always `organization`: no workspace-level override is stored, so the organization's value applies.

          default: organization

    - `value: number`

      The workspace's value for this limiter type: the workspace-level override when `source.type` is `workspace`, otherwise the organization's value.

  - `models: array of string or null`

    Model names this entry's limits apply to, including aliases. `null` when `group.type` is not `"model_group"`. The list covers the models this workspace has access to, so it can differ between workspaces.

  - `rate_limit_id: string`

    The `id` of the organization's rate-limit entry that this entry applies to.

  - `workspace_id: string`

    The ID of the workspace this entry applies to.

### Errors

Any method can also return the general [HTTP errors](https://platform.claude.com/docs/en/api/errors?sdk=http).

Each code below is the value of `error.details.error_code` in the response body.

- `sandbox_egress_restricted` (HTTP status 403)

  The request came from a Claude sandbox with restricted network access, which is not allowed to make this request. Send it from outside the sandbox, or from a sandbox with unrestricted network access.
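
A caller might branch on the error code as in this sketch, which assumes `jq` is installed and the response body is JSON. The name `explain_error` and the printed messages are illustrative.

```bash
# Hypothetical helper: read an error response body on stdin and print a hint.
explain_error() {
  local code
  # A missing error_code becomes an empty string.
  code=$(jq -r '.error.details.error_code // empty')
  case "$code" in
    sandbox_egress_restricted)
      echo "Send this request from outside the restricted sandbox." ;;
    "")
      echo "No error code; check the HTTP status." ;;
    *)
      echo "Unhandled error code: $code" ;;
  esac
}
```

Note that `curl --fail` suppresses the response body on HTTP errors, so omit that flag when the body is needed for this check.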

### Example

```bash
curl "https://api.anthropic.com/v1/organizations/workspaces/$WORKSPACE_ID/rate_limits/$RATE_LIMIT_ID" \
    -H 'Content-Type: application/json' \
    -H 'anthropic-version: 2026-10-21' \
    -H "Authorization: Bearer $ANTHROPIC_API_KEY" \
    -d '{
          "limits": [
            {
              "type": "fast_itpmca",
              "value": 0
            }
          ]
        }'
```

#### Response (200)

```json
{
  "group": {
    "id": "id",
    "display_name": "display_name",
    "type": "model_group"
  },
  "limits": [
    {
      "org_limit": 0,
      "source": {
        "type": "workspace"
      },
      "type": "type",
      "value": 0
    }
  ],
  "models": [
    "string"
  ],
  "rate_limit_id": "rate_limit_id",
  "type": "workspace_rate_limit",
  "workspace_id": "workspace_id"
}
```

### Example (Claude Platform on AWS)

```bash
curl "https://aws-external-anthropic.$AWS_REGION.api.aws/v1/organizations/workspaces/$WORKSPACE_ID/rate_limits/$RATE_LIMIT_ID" \
    -H 'Content-Type: application/json' \
    -H 'anthropic-version: 2026-10-21' \
    --aws-sigv4 "aws:amz:$AWS_REGION:aws-external-anthropic" \
    --user "$AWS_ACCESS_KEY_ID:$AWS_SECRET_ACCESS_KEY" \
    -H "x-amz-security-token: $AWS_SESSION_TOKEN" \
    -H "anthropic-workspace-id: $ANTHROPIC_AWS_WORKSPACE_ID" \
    -d '{
          "limits": [
            {
              "type": "fast_itpmca",
              "value": 0
            }
          ]
        }'
```

## Domain types

### Beta Workspace Rate Limit

- `BetaWorkspaceRateLimit object`

  - `type: "workspace_rate_limit"`

    Object type. Always `workspace_rate_limit` for workspace rate-limit entries.

    default: workspace_rate_limit

  - `group: BetaOrganizationRateLimitModelGroup or BetaOrganizationRateLimitBatchGroup or BetaOrganizationRateLimitTokenCountGroup or 3 more`

    The rate-limit group this entry's limits apply to.

    - `BetaOrganizationRateLimitModelGroup object`

      - `type: "model_group"`

        Always `model_group`: a family of models.

        default: model_group

      - `id: string`

        Opaque identifier of the rate-limit group (for example, `rlg_01VPTCmyiu5ZLsWkcxYG2pY8`). It is the same in every organization and never changes, unlike the entry's own identifier, which differs per organization.

      - `display_name: string`

        Human-readable name of the model group (for example, `Claude Sonnet 4.x`). For display only; it may change.

    - `BetaOrganizationRateLimitBatchGroup object`

      - `type: "batch"`

        Always `batch`: the Message Batches API.

        default: batch

      - `id: string`

        Opaque identifier of the rate-limit group (for example, `rlg_01VPTCmyiu5ZLsWkcxYG2pY8`). It is the same in every organization and never changes, unlike the entry's own identifier, which differs per organization.

    - `BetaOrganizationRateLimitTokenCountGroup object`

      - `type: "token_count"`

        Always `token_count`: the Token Count API.

        default: token_count

      - `id: string`

        Opaque identifier of the rate-limit group (for example, `rlg_01VPTCmyiu5ZLsWkcxYG2pY8`). It is the same in every organization and never changes, unlike the entry's own identifier, which differs per organization.

    - `BetaOrganizationRateLimitFilesGroup object`

      - `type: "files"`

        Always `files`: the Files API.

        default: files

      - `id: string`

        Opaque identifier of the rate-limit group (for example, `rlg_01VPTCmyiu5ZLsWkcxYG2pY8`). It is the same in every organization and never changes, unlike the entry's own identifier, which differs per organization.

    - `BetaOrganizationRateLimitSkillsGroup object`

      - `type: "skills"`

        Always `skills`: the Skills API.

        default: skills

      - `id: string`

        Opaque identifier of the rate-limit group (for example, `rlg_01VPTCmyiu5ZLsWkcxYG2pY8`). It is the same in every organization and never changes, unlike the entry's own identifier, which differs per organization.

    - `BetaOrganizationRateLimitWebSearchGroup object`

      - `type: "web_search"`

        Always `web_search`: the Messages API web search tool.

        default: web_search

      - `id: string`

        Opaque identifier of the rate-limit group (for example, `rlg_01VPTCmyiu5ZLsWkcxYG2pY8`). It is the same in every organization and never changes, unlike the entry's own identifier, which differs per organization.

  - `limits: array of BetaWorkspaceRateLimitValue`

    The workspace's limiter values for this group. By default, only the limiter types with a workspace-level override are listed. With `include_inherited` set to `true`, the limiter types the workspace inherits from the organization are also listed, and `source` marks where each value comes from.

    - `type: string`

      The limiter type (for example, `requests_per_minute` or `input_tokens_per_minute_cache_aware`).

    - `org_limit: number or null`

      The organization-level value for the same limiter type, for reference. `null` when the organization has no limit configured for this limiter type.

    - `source: BetaWorkspaceRateLimitWorkspaceSource or BetaWorkspaceRateLimitOrganizationSource`

      Where `value` comes from. `organization` values are listed only when `include_inherited` is `true`, and then `value` equals `org_limit`.

      - `BetaWorkspaceRateLimitWorkspaceSource object`

        - `type: "workspace"`

          Always `workspace`: a workspace-level override is stored.

          default: workspace

      - `BetaWorkspaceRateLimitOrganizationSource object`

        - `type: "organization"`

          Always `organization`: no workspace-level override is stored, so the organization's value applies.

          default: organization

    - `value: number`

      The workspace's value for this limiter type: the workspace-level override when `source.type` is `workspace`, otherwise the organization's value.

  - `models: array of string or null`

    Model names this entry's limits apply to, including aliases. `null` when `group.type` is not `"model_group"`. The list covers the models this workspace has access to, so it can differ between workspaces.

  - `rate_limit_id: string`

    The `id` of the organization's rate-limit entry that this entry applies to.

  - `workspace_id: string`

    The ID of the workspace this entry applies to.

### Beta Workspace Rate Limit Organization Source

- `BetaWorkspaceRateLimitOrganizationSource object`

  - `type: "organization"`

    Always `organization`: no workspace-level override is stored, so the organization's value applies.

    default: organization

### Beta Workspace Rate Limit Type

- `BetaWorkspaceRateLimitType = "fast_itpmca" or "fast_otpm" or "input_tokens_per_minute" or 6 more`

  Rate limiter type. `input_tokens_per_minute` counts every input token, including cache reads. `input_tokens_per_minute_cache_aware` does not count cache reads; on current models, the organization's input-token limit usually has this type. A workspace limit of either type applies alongside the organization's limit, not in place of it. Because cache reads count toward an `input_tokens_per_minute` limit, a workspace limit of that type can reject requests that read mostly from the cache even while the organization's limit still has room.

  - `"fast_itpmca"`

  - `"fast_otpm"`

  - `"input_tokens_per_minute"`

  - `"input_tokens_per_minute_cache_aware"`

  - `"output_tokens_per_minute"`

  - `"requests_per_minute"`

  - `"tokens_per_day"`

  - `"tokens_per_minute"`

  - `"tool_uses_per_second"`
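
The difference between the two input-token types can be sketched with simple arithmetic. The name `counted_input_tokens` and all numbers are hypothetical, and the sketch models only which tokens are counted, not how the limiter is enforced over time.

```bash
# Hypothetical helper: tokens counted against an input-token limiter.
# $1 = limiter type, $2 = input tokens not read from cache, $3 = cache reads.
counted_input_tokens() {
  case "$1" in
    input_tokens_per_minute)             echo $(( $2 + $3 )) ;;  # cache reads count
    input_tokens_per_minute_cache_aware) echo $(( $2 )) ;;       # cache reads are excluded
    *) return 1 ;;                                               # other types are not modeled
  esac
}

counted_input_tokens input_tokens_per_minute 10000 90000              # prints 100000
counted_input_tokens input_tokens_per_minute_cache_aware 10000 90000  # prints 10000
```

With these example numbers, a workspace `input_tokens_per_minute` limit of 50,000 is exceeded, while a cache-aware organization limit of the same size still has 40,000 tokens of room.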

### Beta Workspace Rate Limit Update Value

- `BetaWorkspaceRateLimitUpdateValue object`

  - `type: BetaWorkspaceRateLimitType`

    Rate limiter type. `input_tokens_per_minute` counts every input token, including cache reads. `input_tokens_per_minute_cache_aware` does not count cache reads; on current models, the organization's input-token limit usually has this type. A workspace limit of either type applies alongside the organization's limit, not in place of it. Because cache reads count toward an `input_tokens_per_minute` limit, a workspace limit of that type can reject requests that read mostly from the cache even while the organization's limit still has room.

    - `"fast_itpmca"`

    - `"fast_otpm"`

    - `"input_tokens_per_minute"`

    - `"input_tokens_per_minute_cache_aware"`

    - `"output_tokens_per_minute"`

    - `"requests_per_minute"`

    - `"tokens_per_day"`

    - `"tokens_per_minute"`

    - `"tool_uses_per_second"`

  - `value: number or null`

    New limit value, as an integer. Set to `null` to clear the workspace override and fall back to the organization limit.

    minimum: 0, maximum: 9007199254740991
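
A client could check `value` against these bounds before sending a request. This is a minimal sketch, assuming a shell with 64-bit integer comparisons and a valid limiter type from the caller; `update_value` is a hypothetical name.

```bash
# Hypothetical helper: print one update object, or fail if the value is invalid.
# $1 = limiter type (not validated here), $2 = integer or null.
update_value() {
  case "$2" in
    null) ;;                          # clears the override
    ''|*[!0-9]*|0?*) return 1 ;;      # reject empty, non-digit, and leading-zero input
    *)
      # Check the length first so the comparison cannot overflow; the maximum is 2^53 - 1.
      [ "${#2}" -le 16 ] && [ "$2" -le 9007199254740991 ] || return 1 ;;
  esac
  printf '{"type":"%s","value":%s}\n' "$1" "$2"
}

update_value requests_per_minute 500   # prints {"type":"requests_per_minute","value":500}
update_value tokens_per_day null       # prints {"type":"tokens_per_day","value":null}
```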

### Beta Workspace Rate Limit Value

- `BetaWorkspaceRateLimitValue object`

  - `type: string`

    The limiter type (for example, `requests_per_minute` or `input_tokens_per_minute_cache_aware`).

  - `org_limit: number or null`

    The organization-level value for the same limiter type, for reference. `null` when the organization has no limit configured for this limiter type.

  - `source: BetaWorkspaceRateLimitWorkspaceSource or BetaWorkspaceRateLimitOrganizationSource`

    Where `value` comes from. `organization` values are listed only when `include_inherited` is `true`, and then `value` equals `org_limit`.

    - `BetaWorkspaceRateLimitWorkspaceSource object`

      - `type: "workspace"`

        Always `workspace`: a workspace-level override is stored.

        default: workspace

    - `BetaWorkspaceRateLimitOrganizationSource object`

      - `type: "organization"`

        Always `organization`: no workspace-level override is stored, so the organization's value applies.

        default: organization

  - `value: number`

    The workspace's value for this limiter type: the workspace-level override when `source.type` is `workspace`, otherwise the organization's value.
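
These fields are enough to spot overrides that are stored above the organization's value and therefore capped by it. One way to do this, assuming `jq` is installed, is sketched here; `capped_overrides` is a hypothetical name.

```bash
# Hypothetical helper: read one BetaWorkspaceRateLimit object on stdin and
# print the limiter types whose override exceeds the organization limit.
capped_overrides() {
  jq -r '
    .limits[]
    # Skip inherited values and types with no organization limit.
    | select(.source.type == "workspace" and .org_limit != null)
    | select(.value > .org_limit)
    | .type
  '
}
```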

### Beta Workspace Rate Limit Workspace Source

- `BetaWorkspaceRateLimitWorkspaceSource object`

  - `type: "workspace"`

    Always `workspace`: a workspace-level override is stored.

    default: workspace