---
title: Rate Limits
url: https://platform.claude.com/docs/en/api/beta/organization/rate_limits
---

# Rate Limits

## List Organization Rate Limits

**GET** `/v1/organizations/rate_limits`

List Messages API rate limits for your organization.

Each entry corresponds to one rate-limit group (either a model family
or an API-surface category such as the Message Batches API or the web
search tool) and contains the set of limiter values that apply to it.

When `limit` is omitted, every matching entry is returned in a single
page; when `limit` truncates the result, follow `next_page` to fetch
the remaining entries.
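
A minimal sketch of this pagination loop, assuming `curl` and `jq` are installed and `ANTHROPIC_API_KEY` is set. The function name `list_rate_limits` and the page size of 100 are illustrative choices, not part of the API.

```bash
# Print every rate-limit entry as one compact JSON object per line.
# Assumptions: jq is installed; the function name and limit=100 are hypothetical.
list_rate_limits() {
  local page="" body
  while :; do
    # Send the page cursor only after the first request.
    if [ -n "$page" ]; then
      set -- --data-urlencode "page=$page"
    else
      set --
    fi

    # -G places the --data-urlencode values in the query string of a GET request.
    body=$(curl -sSf -G https://api.anthropic.com/v1/organizations/rate_limits \
        -H 'anthropic-version: 2026-10-21' \
        -H "Authorization: Bearer $ANTHROPIC_API_KEY" \
        --data-urlencode "limit=100" "$@") || return 1

    printf '%s\n' "$body" | jq -c '.data[]'

    # A null next_page becomes an empty string, which ends the loop.
    page=$(printf '%s\n' "$body" | jq -r '.next_page // empty')
    [ -n "$page" ] || break
  done
}
```

Because the cursor is opaque, the sketch URL-encodes it and passes it back unchanged instead of parsing it.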

### Query parameters

- `group_type: optional "batch" or "files" or "model_group" or 3 more`

  Filter by group type.

  - `"batch"`

  - `"files"`

  - `"model_group"`

  - `"skills"`

  - `"token_count"`

  - `"web_search"`

- `limit: optional number`

  Maximum number of items to return per page. Ranges from `1` to `1000`.

  When omitted, every remaining entry is returned in a single page and `next_page` is `null`.

  minimum: 1, maximum: 1000

- `model: optional string`

  Return only the entry that contains this model. Accepts full model names and aliases. Returns 404 if the model is not found or has no rate limits for this organization.

- `page: optional string`

  Opaque cursor from a previous response's `next_page`.
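
One way to use the `model` filter is to treat its 404 response as a distinct outcome rather than a generic failure. This sketch assumes `ANTHROPIC_API_KEY` is set; the function name `rate_limit_for_model` and its return codes are hypothetical.

```bash
# Print the response body for one model name or alias.
# Hypothetical return codes: 0 = found, 2 = 404, 1 = any other failure.
rate_limit_for_model() {
  local model="$1" response code

  # -w appends the HTTP status code on its own final line.
  response=$(curl -sS -G -w '\n%{http_code}' \
      https://api.anthropic.com/v1/organizations/rate_limits \
      -H 'anthropic-version: 2026-10-21' \
      -H "Authorization: Bearer $ANTHROPIC_API_KEY" \
      --data-urlencode "model=$model") || return 1

  code=$(printf '%s\n' "$response" | tail -n 1)
  case "$code" in
    200) printf '%s\n' "$response" | sed '$d' ;;  # drop the status line
    404) echo "no rate limits found for model: $model" >&2; return 2 ;;
    *)   echo "unexpected HTTP status: $code" >&2; return 1 ;;
  esac
}
```

A 404 covers both an unknown model and a model with no rate limits for the organization, so the status code alone does not tell the two cases apart.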

### Headers

- `"anthropic-version": optional string`

  The version of the Claude API you want to use.

  Read more about [versioning and the version history](https://platform.claude.com/docs/en/api/versioning?sdk=http).

### Returns

- `data: array of BetaOrganizationRateLimit`

  Rate-limit entries for the organization, one per group.

  - `type: "rate_limit"`

    Object type. Always `rate_limit` for organization rate-limit entries.

    default: rate_limit

  - `id: string`

    Identifier of this rate-limit entry. It is stable within the organization and differs between organizations; the group's own identifier is `group.id`. Pass it as `rate_limit_id` to set a workspace's overrides for this group.

  - `group: BetaOrganizationRateLimitModelGroup or BetaOrganizationRateLimitBatchGroup or BetaOrganizationRateLimitTokenCountGroup or 3 more`

    The rate-limit group this entry's limits apply to.

    - `BetaOrganizationRateLimitModelGroup object`

      - `type: "model_group"`

        Always `model_group`: a family of models.

        default: model_group

      - `id: string`

        Opaque identifier of the rate-limit group (for example, `rlg_01VPTCmyiu5ZLsWkcxYG2pY8`). It is the same in every organization and never changes, unlike the entry's own identifier, which differs per organization.

      - `display_name: string`

        Human-readable name of the model group (for example, `Claude Sonnet 4.x`). For display only; it may change.

    - `BetaOrganizationRateLimitBatchGroup object`

      - `type: "batch"`

        Always `batch`: the Message Batches API.

        default: batch

      - `id: string`

        Opaque identifier of the rate-limit group (for example, `rlg_01VPTCmyiu5ZLsWkcxYG2pY8`). It is the same in every organization and never changes, unlike the entry's own identifier, which differs per organization.

    - `BetaOrganizationRateLimitTokenCountGroup object`

      - `type: "token_count"`

        Always `token_count`: the Token Count API.

        default: token_count

      - `id: string`

        Opaque identifier of the rate-limit group (for example, `rlg_01VPTCmyiu5ZLsWkcxYG2pY8`). It is the same in every organization and never changes, unlike the entry's own identifier, which differs per organization.

    - `BetaOrganizationRateLimitFilesGroup object`

      - `type: "files"`

        Always `files`: the Files API.

        default: files

      - `id: string`

        Opaque identifier of the rate-limit group (for example, `rlg_01VPTCmyiu5ZLsWkcxYG2pY8`). It is the same in every organization and never changes, unlike the entry's own identifier, which differs per organization.

    - `BetaOrganizationRateLimitSkillsGroup object`

      - `type: "skills"`

        Always `skills`: the Skills API.

        default: skills

      - `id: string`

        Opaque identifier of the rate-limit group (for example, `rlg_01VPTCmyiu5ZLsWkcxYG2pY8`). It is the same in every organization and never changes, unlike the entry's own identifier, which differs per organization.

    - `BetaOrganizationRateLimitWebSearchGroup object`

      - `type: "web_search"`

        Always `web_search`: the Messages API web search tool.

        default: web_search

      - `id: string`

        Opaque identifier of the rate-limit group (for example, `rlg_01VPTCmyiu5ZLsWkcxYG2pY8`). It is the same in every organization and never changes, unlike the entry's own identifier, which differs per organization.

  - `limits: array of BetaOrganizationRateLimitValue`

    The limiter values that apply to this group.

    - `type: string`

      The limiter type (for example, `requests_per_minute` or `input_tokens_per_minute_cache_aware`).

    - `value: number`

      The configured limit value for this limiter type.

  - `models: array of string or null`

    Model names this entry's limits apply to, including aliases. `null` when `group.type` is not `"model_group"`. The list covers the models your organization has access to, so it can differ between organizations.

- `next_page: string or null`

  Opaque cursor for the next page of results, or `null` when no entries remain beyond this response.
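
Only `model_group` entries carry `display_name`, and `models` is `null` for every other group type, so code that reads the response needs to handle both cases. A minimal sketch, assuming `jq` is installed; the function name `summarize_rate_limits` and the column layout are illustrative.

```bash
# Read a response body on stdin and print one tab-separated row per limiter:
# group name, number of models, limiter type, limit value.
# The group name falls back to group.type when display_name is absent,
# and a null models field is counted as zero models.
# Assumption: the function name and columns are hypothetical.
summarize_rate_limits() {
  jq -r '
    .data[]
    | (.group.display_name // .group.type) as $name
    | ((.models // []) | length) as $model_count
    | .limits[]
    | [$name, $model_count, .type, .value]
    | @tsv
  '
}
```

Since `display_name` may change, it suits output like this table but not lookups; match on `group.id` instead.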

### Example

```bash
curl https://api.anthropic.com/v1/organizations/rate_limits \
    -H 'anthropic-version: 2026-10-21' \
    -H "Authorization: Bearer $ANTHROPIC_API_KEY"
```

#### Response (200)

```json
{
  "data": [
    {
      "id": "id",
      "group": {
        "id": "id",
        "display_name": "display_name",
        "type": "model_group"
      },
      "limits": [
        {
          "type": "type",
          "value": 0
        }
      ],
      "models": [
        "string"
      ],
      "type": "rate_limit"
    }
  ],
  "next_page": "next_page"
}
```
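
Given a saved response with this shape, a single limiter value can be looked up locally without another request. A sketch assuming `jq` is installed; the function name `limit_for` and the file name `rate_limits.json` are hypothetical.

```bash
# Usage (hypothetical file name): limit_for MODEL LIMITER_TYPE < rate_limits.json
# Prints the matching value, or nothing if the model or limiter type is absent.
limit_for() {
  # .models[]? yields no items when models is null, so non-model groups are skipped.
  jq -r --arg model "$1" --arg limiter "$2" '
    .data[]
    | select(any(.models[]?; . == $model))
    | .limits[]
    | select(.type == $limiter)
    | .value
  '
}
```

For example, `limit_for "$MODEL" requests_per_minute < rate_limits.json` prints the request limit for the group that contains `$MODEL`, if that limiter is present.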

### Example (Claude Platform on AWS)

```bash
curl "https://aws-external-anthropic.$AWS_REGION.api.aws/v1/organizations/rate_limits" \
    -H 'anthropic-version: 2026-10-21' \
    --aws-sigv4 "aws:amz:$AWS_REGION:aws-external-anthropic" \
    --user "$AWS_ACCESS_KEY_ID:$AWS_SECRET_ACCESS_KEY" \
    -H "x-amz-security-token: $AWS_SESSION_TOKEN" \
    -H "anthropic-workspace-id: $ANTHROPIC_AWS_WORKSPACE_ID"
```
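
The `x-amz-security-token` header accompanies temporary AWS credentials; long-term access keys have no session token. A sketch that sends the header only when a token is set, assuming your setup accepts either credential type and your `curl` build supports `--aws-sigv4`. The function name `aws_rate_limits` is hypothetical.

```bash
# Fetch rate limits through Claude Platform on AWS.
# Assumptions: the function name is hypothetical, and requests signed without
# a session token are accepted in your setup.
aws_rate_limits() {
  # Reuse the positional parameters to hold the optional header.
  if [ -n "${AWS_SESSION_TOKEN:-}" ]; then
    set -- -H "x-amz-security-token: $AWS_SESSION_TOKEN"
  else
    set --
  fi

  curl -sSf "https://aws-external-anthropic.$AWS_REGION.api.aws/v1/organizations/rate_limits" \
      -H 'anthropic-version: 2026-10-21' \
      --aws-sigv4 "aws:amz:$AWS_REGION:aws-external-anthropic" \
      --user "$AWS_ACCESS_KEY_ID:$AWS_SECRET_ACCESS_KEY" \
      -H "anthropic-workspace-id: $ANTHROPIC_AWS_WORKSPACE_ID" \
      "$@"
}
```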

### Example (Google Cloud, Anthropic managed)

```bash
curl "https://claude.googleapis.com/v1/projects/$ANTHROPIC_GOOGLE_CLOUD_PROJECT/locations/global/claudeOrganization/invoke/v1/organizations/rate_limits" \
    -H 'anthropic-version: 2026-10-21' \
    -H "Authorization: Bearer $(gcloud auth application-default print-access-token)"
```

## Domain types

### Beta Organization Rate Limit

- `BetaOrganizationRateLimit object`

  - `type: "rate_limit"`

    Object type. Always `rate_limit` for organization rate-limit entries.

    default: rate_limit

  - `id: string`

    Identifier of this rate-limit entry. It is stable within the organization and differs between organizations; the group's own identifier is `group.id`. Pass it as `rate_limit_id` to set a workspace's overrides for this group.

  - `group: BetaOrganizationRateLimitModelGroup or BetaOrganizationRateLimitBatchGroup or BetaOrganizationRateLimitTokenCountGroup or 3 more`

    The rate-limit group this entry's limits apply to.

    - `BetaOrganizationRateLimitModelGroup object`

      - `type: "model_group"`

        Always `model_group`: a family of models.

        default: model_group

      - `id: string`

        Opaque identifier of the rate-limit group (for example, `rlg_01VPTCmyiu5ZLsWkcxYG2pY8`). It is the same in every organization and never changes, unlike the entry's own identifier, which differs per organization.

      - `display_name: string`

        Human-readable name of the model group (for example, `Claude Sonnet 4.x`). For display only; it may change.

    - `BetaOrganizationRateLimitBatchGroup object`

      - `type: "batch"`

        Always `batch`: the Message Batches API.

        default: batch

      - `id: string`

        Opaque identifier of the rate-limit group (for example, `rlg_01VPTCmyiu5ZLsWkcxYG2pY8`). It is the same in every organization and never changes, unlike the entry's own identifier, which differs per organization.

    - `BetaOrganizationRateLimitTokenCountGroup object`

      - `type: "token_count"`

        Always `token_count`: the Token Count API.

        default: token_count

      - `id: string`

        Opaque identifier of the rate-limit group (for example, `rlg_01VPTCmyiu5ZLsWkcxYG2pY8`). It is the same in every organization and never changes, unlike the entry's own identifier, which differs per organization.

    - `BetaOrganizationRateLimitFilesGroup object`

      - `type: "files"`

        Always `files`: the Files API.

        default: files

      - `id: string`

        Opaque identifier of the rate-limit group (for example, `rlg_01VPTCmyiu5ZLsWkcxYG2pY8`). It is the same in every organization and never changes, unlike the entry's own identifier, which differs per organization.

    - `BetaOrganizationRateLimitSkillsGroup object`

      - `type: "skills"`

        Always `skills`: the Skills API.

        default: skills

      - `id: string`

        Opaque identifier of the rate-limit group (for example, `rlg_01VPTCmyiu5ZLsWkcxYG2pY8`). It is the same in every organization and never changes, unlike the entry's own identifier, which differs per organization.

    - `BetaOrganizationRateLimitWebSearchGroup object`

      - `type: "web_search"`

        Always `web_search`: the Messages API web search tool.

        default: web_search

      - `id: string`

        Opaque identifier of the rate-limit group (for example, `rlg_01VPTCmyiu5ZLsWkcxYG2pY8`). It is the same in every organization and never changes, unlike the entry's own identifier, which differs per organization.

  - `limits: array of BetaOrganizationRateLimitValue`

    The limiter values that apply to this group.

    - `type: string`

      The limiter type (for example, `requests_per_minute` or `input_tokens_per_minute_cache_aware`).

    - `value: number`

      The configured limit value for this limiter type.

  - `models: array of string or null`

    Model names this entry's limits apply to, including aliases. `null` when `group.type` is not `"model_group"`. The list covers the models your organization has access to, so it can differ between organizations.
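
Because `group.id` is the same in every organization while the entry's `id` is not, a script shared across organizations can store the group identifier and resolve the entry identifier at run time. A minimal sketch, assuming `jq` is installed; the function name `entry_id_for_group` and the file name `rate_limits.json` are hypothetical.

```bash
# Read a list response on stdin and print the organization-specific entry id
# for the given group id. Prints nothing if the group is not in the response.
# Assumption: the function name is hypothetical.
entry_id_for_group() {
  jq -r --arg group_id "$1" '.data[] | select(.group.id == $group_id) | .id'
}
```

For example, `entry_id_for_group rlg_01VPTCmyiu5ZLsWkcxYG2pY8 < rate_limits.json` prints the value to pass as `rate_limit_id` when setting a workspace's overrides for that group.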

### Beta Organization Rate Limit Batch Group

- `BetaOrganizationRateLimitBatchGroup object`

  - `type: "batch"`

    Always `batch`: the Message Batches API.

    default: batch

  - `id: string`

    Opaque identifier of the rate-limit group (for example, `rlg_01VPTCmyiu5ZLsWkcxYG2pY8`). It is the same in every organization and never changes, unlike the entry's own identifier, which differs per organization.

### Beta Organization Rate Limit Files Group

- `BetaOrganizationRateLimitFilesGroup object`

  - `type: "files"`

    Always `files`: the Files API.

    default: files

  - `id: string`

    Opaque identifier of the rate-limit group (for example, `rlg_01VPTCmyiu5ZLsWkcxYG2pY8`). It is the same in every organization and never changes, unlike the entry's own identifier, which differs per organization.

### Beta Organization Rate Limit Model Group

- `BetaOrganizationRateLimitModelGroup object`

  - `type: "model_group"`

    Always `model_group`: a family of models.

    default: model_group

  - `id: string`

    Opaque identifier of the rate-limit group (for example, `rlg_01VPTCmyiu5ZLsWkcxYG2pY8`). It is the same in every organization and never changes, unlike the entry's own identifier, which differs per organization.

  - `display_name: string`

    Human-readable name of the model group (for example, `Claude Sonnet 4.x`). For display only; it may change.

### Beta Organization Rate Limit Skills Group

- `BetaOrganizationRateLimitSkillsGroup object`

  - `type: "skills"`

    Always `skills`: the Skills API.

    default: skills

  - `id: string`

    Opaque identifier of the rate-limit group (for example, `rlg_01VPTCmyiu5ZLsWkcxYG2pY8`). It is the same in every organization and never changes, unlike the entry's own identifier, which differs per organization.

### Beta Organization Rate Limit Token Count Group

- `BetaOrganizationRateLimitTokenCountGroup object`

  - `type: "token_count"`

    Always `token_count`: the Token Count API.

    default: token_count

  - `id: string`

    Opaque identifier of the rate-limit group (for example, `rlg_01VPTCmyiu5ZLsWkcxYG2pY8`). It is the same in every organization and never changes, unlike the entry's own identifier, which differs per organization.

### Beta Organization Rate Limit Value

- `BetaOrganizationRateLimitValue object`

  - `type: string`

    The limiter type (for example, `requests_per_minute` or `input_tokens_per_minute_cache_aware`).

  - `value: number`

    The configured limit value for this limiter type.
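
An entry's `limits` array of `type`/`value` pairs can be folded into a single object keyed by limiter type. This sketch assumes `jq` is installed and that each limiter type appears at most once per entry; the function name `limits_as_map` is hypothetical.

```bash
# Read one rate-limit entry on stdin and print {"<type>": <value>, ...}.
# An empty limits array produces {}.
# Assumption: limiter types are unique within an entry (a later duplicate would win).
limits_as_map() {
  jq -c '.limits | map({(.type): .value}) | add // {}'
}
```

Since `type` is an open string rather than a fixed set of values, keying by it lets unfamiliar limiter types pass through unchanged.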

### Beta Organization Rate Limit Web Search Group

- `BetaOrganizationRateLimitWebSearchGroup object`

  - `type: "web_search"`

    Always `web_search`: the Messages API web search tool.

    default: web_search

  - `id: string`

    Opaque identifier of the rate-limit group (for example, `rlg_01VPTCmyiu5ZLsWkcxYG2pY8`). It is the same in every organization and never changes, unlike the entry's own identifier, which differs per organization.