---
title: RBAC Group Default
url: https://platform.claude.com/docs/en/api/beta/organization/claude_code/managed_settings/rbac_group_default
---

# RBAC Group Default

## Get RBAC Group Default Claude Code Managed Settings

**GET** `/v1/organizations/claude_code/managed_settings/rbac_group_default`

Retrieve the default Claude Code managed settings. In `rbac_groups` mode, these settings apply to members who do not belong to any RBAC Group in `rbac_group_order`.

**Accepted credentials:** an organization-level Admin API key with the `read:claude_code_managed_settings` scope.

Every request must include the beta header `anthropic-beta: ce-claude-code-managed-settings-2026-10-06`. A request without it, or from an organization not enabled for this beta, returns `404`. The Claude Code Managed Settings API is in beta and is available to Claude Enterprise organizations only.
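
Because a `404` has two possible causes, it can help to rule one out. The following is a minimal sketch that always sends the beta header, so a `404` most likely means the organization is not enabled for the beta. The function names and messages are hypothetical, and it assumes `ANTHROPIC_API_KEY` holds an Admin API key with the read scope.

```bash
# Hypothetical helper: send the GET request and print only the HTTP status code.
default_settings_status() {
  curl -s -o /dev/null -w '%{http_code}' \
      https://api.anthropic.com/v1/organizations/claude_code/managed_settings/rbac_group_default \
      -H 'anthropic-version: 2026-10-21' \
      -H 'anthropic-beta: ce-claude-code-managed-settings-2026-10-06' \
      -H "Authorization: Bearer $ANTHROPIC_API_KEY"
}

# Hypothetical helper: turn the status code into a short message.
check_beta_access() {
  local status
  status=$(default_settings_status)
  case "$status" in
    200) echo "ok" ;;
    # The beta header was sent, so the remaining documented cause is enablement.
    404) echo "organization is probably not enabled for this beta" ;;
    *)   echo "unexpected status: $status" ;;
  esac
}

# Usage: check_beta_access
```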

### Headers

- `"anthropic-version": optional string`

  The version of the Claude API you want to use.

  Read more about [versioning and our version history](https://platform.claude.com/docs/en/api/versioning?sdk=http).

- `"anthropic-beta": array of AnthropicBeta`

  This endpoint is in beta: requests must send `ce-claude-code-managed-settings-2026-10-06` in this header.

  - `string`

  - `"computer-use-2024-10-22"`

  - `"computer-use-2025-01-24"`

  - `"output-128k-2025-02-19"`

  - `"mcp-client-2025-04-04"`

  - `"mcp-client-2025-11-20"`

  - `"dev-full-thinking-2025-05-14"`

  - `"interleaved-thinking-2025-05-14"`

  - `"code-execution-2025-05-22"`

  - `"context-1m-2025-08-07"`

  - `"context-management-2025-06-27"`

  - `"model-context-window-exceeded-2025-08-26"`

  - `"fast-mode-2026-02-01"`

  - `"output-300k-2026-03-24"`

  - `"user-profiles-2026-03-24"`

  - `"user-profiles-2026-08-18"`

  - `"user-profiles-2026-09-04"`

  - `"advisor-tool-2026-03-01"`

  - `"managed-agents-2026-04-01"`

  - `"dreaming-2026-04-21"`

  - `"thinking-token-count-2026-05-13"`

  - `"server-side-fallback-2026-06-01"`

  - `"server-side-fallback-2026-07-01"`

  - `"fallback-credit-2026-06-01"`

  - `"fallback-credit-2026-07-01"`

  - `"agent-memory-2026-07-22"`

  - `"mid-conversation-tool-changes-2026-07-01"`

  - `"compact-2026-01-12"`

  - `"computer-use-2025-11-24"`

  - `"mcp-tunnels-2026-06-22"`

  - `"structured-outputs-2025-11-13"`

  - `"task-budgets-2026-03-13"`

  - `"thinking-display-updates-2026-08-18"`

  - `"mid-conversation-output-config-2026-07-01"`

  - `"thinking-binding-controls-2026-08-01"`

  - `"mid-conversation-system-clear-at-2026-08-21"`

  - `"compact-2026-09-04"`

  - `"inline-tools-2026-09-15"`

  - `"mcp-client-2026-09-15"`

  - `"ce-plugins-2026-09-01"`

  - `"spend-limit-reads-2026-09-26"`

  - `"telemetry-destinations-2026-08-11"`

  - `"webhooks-2026-10-07"`

  - `"admin-user-sign-out-2026-10-08"`

  - `"message-threads-2026-08-12"`

  - `"analytics-usage-cost-2026-08-24"`

  - `"experimental-claude-tag-2026-10-21"`

  - `"admin-ip-allowlist-2026-10-22"`

  - `"ce-claude-code-managed-settings-2026-10-06"`

  - `"ce-connectors-2026-09-16"`

  - `"ce-project-tags-2026-10-09"`

  - `"efs-2026-10-01"`

  - `"google-managed-data-controls-2026-09-01"`

  - `"mcp-client-2026-11-21"`

  - `"platform-efs-attestation-2026-11-05"`

  - `"resumption-2026-10-08"`

  - `"thinking-display-titles-2026-12-01"`

  - `"user-profiles-billing-2026-10-01"`

### Returns

- `BetaClaudeCodeRBACGroupDefaultManagedSettings object`

  - `type: "claude_code_rbac_group_default_managed_settings"`

    Always `claude_code_rbac_group_default_managed_settings`.

    default: claude_code_rbac_group_default_managed_settings

  - `settings: map[unknown] or null`

    The default settings document, or `null` if none are set or the document can no longer be read. To tell these cases apart, check `updated_at`: it is `null` only when none are set. An unreadable document is returned as `null` until it is replaced.

  - `updated_at: string or null`

    When the default settings last changed, in RFC 3339 format, or `null` if none are set.

    format: date-time
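
Together, `settings` and `updated_at` describe three states. This sketch classifies a response body by checking `updated_at` first. It assumes `jq` is installed; the function name, the state labels, and `response.json` are hypothetical.

```bash
# Hypothetical helper: read a response body on stdin and print its state.
# The labels "unset", "unreadable" and "set" are illustrative, not API values.
default_settings_state() {
  jq -r '
    if .updated_at == null then "unset"        # no default settings are set
    elif .settings == null then "unreadable"   # stored, but cannot be read
    else "set"
    end'
}

# Usage: default_settings_state < response.json
```

The order of the checks matters: testing `settings` alone would report an unreadable document as if no default were set.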

### Errors

Any method can also return the general [HTTP errors](https://platform.claude.com/docs/en/api/errors?sdk=http).

Each code below is the value of `error.details.error_code` in the response body.

- `cmek_feature_unsupported` (HTTP status 400)

  The stored settings document cannot currently be read or replaced. Contact support. If you no longer need these settings, you can instead delete the group's settings or clear the default.

- `cmek_key_disabled` (HTTP status 400)

  The workspace's customer-managed encryption key is disabled or revoked. Re-enable the key, then retry.
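
Both codes share HTTP status 400, so a client has to read `error.details.error_code` to tell them apart. A minimal sketch, assuming `jq` is installed; the function names, the messages, and `error.json` are hypothetical.

```bash
# Hypothetical helper: print error.details.error_code from a body on stdin,
# or nothing when the field is absent.
error_code() {
  jq -r '.error.details.error_code // empty'
}

# Hypothetical helper: map a code to the next step described for it.
read_error_hint() {
  case "$1" in
    cmek_feature_unsupported) echo "contact support, or clear the default" ;;
    cmek_key_disabled)        echo "re-enable the key, then retry" ;;
    *)                        echo "handle as a general HTTP error" ;;
  esac
}

# Usage: read_error_hint "$(error_code < error.json)"
```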

### Example

```bash
curl https://api.anthropic.com/v1/organizations/claude_code/managed_settings/rbac_group_default \
    -H 'anthropic-version: 2026-10-21' \
    -H 'anthropic-beta: ce-claude-code-managed-settings-2026-10-06' \
    -H "Authorization: Bearer $ANTHROPIC_API_KEY"
```

#### Response (200)

```json
{
  "settings": {
    "foo": "bar"
  },
  "type": "claude_code_rbac_group_default_managed_settings",
  "updated_at": "2019-12-27T18:11:19.117Z"
}
```
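
The update method replaces the whole document, so changing a single key means starting from this response. The sketch below turns a GET response into an update body with one extra `permissions.deny` rule. It assumes `jq` is installed; the function name and file names are hypothetical.

```bash
# Hypothetical helper: read a GET response on stdin and print a POST body
# that keeps the existing settings and appends one deny rule ($1).
add_deny_rule() {
  jq --arg rule "$1" '
    if .settings == null and .updated_at != null then
      # Stored but unreadable: stop rather than overwrite it by accident.
      error("stored settings document is unreadable")
    else
      # Remove the rule if present, then append it, so it appears only once.
      {settings: ((.settings // {})
        | .permissions.deny = ((.permissions.deny // []) - [$rule] + [$rule]))}
    end'
}

# Usage: add_deny_rule 'Read(./.env)' < response.json > body.json
```

This page describes no conditional update, so a change made by someone else between the read and the write would presumably be overwritten.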

## Update RBAC Group Default Claude Code Managed Settings

**POST** `/v1/organizations/claude_code/managed_settings/rbac_group_default`

Set or replace the default Claude Code managed settings, or clear them with `null`.

**Accepted credentials:** an organization-level Admin API key with the `write:claude_code_managed_settings` scope.

Every request must include the beta header `anthropic-beta: ce-claude-code-managed-settings-2026-10-06`. A request without it, or from an organization not enabled for this beta, returns `404`. The Claude Code Managed Settings API is in beta and is available to Claude Enterprise organizations only.

A write that returns `503` may still have been applied. Retrying it is safe.
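
A minimal sketch of such a retry, resending the same body only on `503`. The function name, the limit of four attempts, the wait times, and the file names are assumptions, not API requirements.

```bash
# Hypothetical helper: POST the body in file $1, retrying only on 503.
# Writes the last response to response.json and prints the final status code.
post_with_retry() {
  local body_file attempt status
  body_file=$1
  for attempt in 1 2 3 4; do  # assumed attempt limit
    status=$(curl -s -o response.json -w '%{http_code}' \
        https://api.anthropic.com/v1/organizations/claude_code/managed_settings/rbac_group_default \
        -H 'Content-Type: application/json' \
        -H 'anthropic-version: 2026-10-21' \
        -H 'anthropic-beta: ce-claude-code-managed-settings-2026-10-06' \
        -H "Authorization: Bearer $ANTHROPIC_API_KEY" \
        --data-binary "@$body_file")
    [ "$status" = 503 ] || break
    # Assumed backoff: wait 2, 4, then 6 seconds; no wait after the last attempt.
    [ "$attempt" -eq 4 ] || sleep $((attempt * 2))
  done
  echo "$status"
}

# Usage: post_with_retry body.json
```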

### Headers

- `"anthropic-version": optional string`

  The version of the Claude API you want to use.

  Read more about [versioning and our version history](https://platform.claude.com/docs/en/api/versioning?sdk=http).

- `"anthropic-beta": array of AnthropicBeta`

  This endpoint is in beta: requests must send `ce-claude-code-managed-settings-2026-10-06` in this header.

  - `string`

  - `"computer-use-2024-10-22"`

  - `"computer-use-2025-01-24"`

  - `"output-128k-2025-02-19"`

  - `"mcp-client-2025-04-04"`

  - `"mcp-client-2025-11-20"`

  - `"dev-full-thinking-2025-05-14"`

  - `"interleaved-thinking-2025-05-14"`

  - `"code-execution-2025-05-22"`

  - `"context-1m-2025-08-07"`

  - `"context-management-2025-06-27"`

  - `"model-context-window-exceeded-2025-08-26"`

  - `"fast-mode-2026-02-01"`

  - `"output-300k-2026-03-24"`

  - `"user-profiles-2026-03-24"`

  - `"user-profiles-2026-08-18"`

  - `"user-profiles-2026-09-04"`

  - `"advisor-tool-2026-03-01"`

  - `"managed-agents-2026-04-01"`

  - `"dreaming-2026-04-21"`

  - `"thinking-token-count-2026-05-13"`

  - `"server-side-fallback-2026-06-01"`

  - `"server-side-fallback-2026-07-01"`

  - `"fallback-credit-2026-06-01"`

  - `"fallback-credit-2026-07-01"`

  - `"agent-memory-2026-07-22"`

  - `"mid-conversation-tool-changes-2026-07-01"`

  - `"compact-2026-01-12"`

  - `"computer-use-2025-11-24"`

  - `"mcp-tunnels-2026-06-22"`

  - `"structured-outputs-2025-11-13"`

  - `"task-budgets-2026-03-13"`

  - `"thinking-display-updates-2026-08-18"`

  - `"mid-conversation-output-config-2026-07-01"`

  - `"thinking-binding-controls-2026-08-01"`

  - `"mid-conversation-system-clear-at-2026-08-21"`

  - `"compact-2026-09-04"`

  - `"inline-tools-2026-09-15"`

  - `"mcp-client-2026-09-15"`

  - `"ce-plugins-2026-09-01"`

  - `"spend-limit-reads-2026-09-26"`

  - `"telemetry-destinations-2026-08-11"`

  - `"webhooks-2026-10-07"`

  - `"admin-user-sign-out-2026-10-08"`

  - `"message-threads-2026-08-12"`

  - `"analytics-usage-cost-2026-08-24"`

  - `"experimental-claude-tag-2026-10-21"`

  - `"admin-ip-allowlist-2026-10-22"`

  - `"ce-claude-code-managed-settings-2026-10-06"`

  - `"ce-connectors-2026-09-16"`

  - `"ce-project-tags-2026-10-09"`

  - `"efs-2026-10-01"`

  - `"google-managed-data-controls-2026-09-01"`

  - `"mcp-client-2026-11-21"`

  - `"platform-efs-attestation-2026-11-05"`

  - `"resumption-2026-10-08"`

  - `"thinking-display-titles-2026-12-01"`

  - `"user-profiles-billing-2026-10-01"`

### Body parameters

- `settings: map[unknown] or null`

  The whole settings document, as a JSON object of Claude Code managed settings. An object replaces any stored document; `null` clears the default settings. The document can be at most 1 MiB, measured as compact JSON with non-ASCII characters written as Unicode escapes.
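
The measured size can differ from the file size on disk: whitespace does not count, while a character such as `é` counts as the six bytes of `\u00e9`. This sketch estimates the size locally before sending. It assumes `jq` is installed and that its output is close to the server's serialization, so treat results near the limit as approximate. The function names and `settings.json` are hypothetical.

```bash
MAX_SETTINGS_BYTES=$((1024 * 1024))  # 1 MiB

# Hypothetical helper: byte count of file $1 as compact, ASCII-escaped JSON.
# --join-output suppresses the trailing newline so it is not counted.
settings_size() {
  jq --compact-output --ascii-output --join-output . "$1" | wc -c | tr -d ' '
}

# Hypothetical helper: succeed only when the estimate is within the limit.
settings_fit() {
  [ "$(settings_size "$1")" -le "$MAX_SETTINGS_BYTES" ]
}

# Usage: settings_fit settings.json || echo "settings document is too large"
```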

### Returns

- `BetaClaudeCodeRBACGroupDefaultManagedSettings object`

  - `type: "claude_code_rbac_group_default_managed_settings"`

    Always `claude_code_rbac_group_default_managed_settings`.

    default: claude_code_rbac_group_default_managed_settings

  - `settings: map[unknown] or null`

    The default settings document, or `null` if none are set or the document can no longer be read. To tell these cases apart, check `updated_at`: it is `null` only when none are set. An unreadable document is returned as `null` until it is replaced.

  - `updated_at: string or null`

    When the default settings last changed, in RFC 3339 format, or `null` if none are set.

    format: date-time

### Errors

Any method can also return the general [HTTP errors](https://platform.claude.com/docs/en/api/errors?sdk=http).

Each code below is the value of `error.details.error_code` in the response body.

- `cmek_feature_unsupported` (HTTP status 400)

  The stored settings document cannot currently be read or replaced. Contact support. If you no longer need these settings, you can instead delete the group's settings or clear the default.

- `cmek_key_disabled` (HTTP status 400)

  The workspace's customer-managed encryption key is disabled or revoked. Re-enable the key, then retry.

- `request_body_timeout` (HTTP status 400)

  The request body did not finish arriving in time, so nothing was done. Send a smaller body, or send it over a faster connection.

- `settings_document_limit_exceeded` (HTTP status 400)

  The organization has reached its limit on settings documents, which counts unused ones. An owner can remove unused documents in claude.ai. Deleting a group's settings or clearing the default settings also frees a document, if nothing else uses it. None of these options works once the organization has also reached its settings history limit.

- `settings_history_limit_exceeded` (HTTP status 400)

  The organization has reached its settings history limit, a cap on stored versions of its settings documents. Nothing in the API or claude.ai lowers the count, so contact support. Creating or deleting group settings, creating or clearing the default settings, and reordering are refused. Changing the mode still works, unless it would copy the organization settings into a new default.

- `sandbox_egress_restricted` (HTTP status 403)

  The request came from a Claude sandbox with restricted network access, and such sandboxes cannot make this request. Send it from outside the sandbox, or from a sandbox with unrestricted network access.
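
For automation, these codes can be grouped by the kind of action they call for. The grouping below is one reading of the descriptions above, not part of the API; the function name, the category labels, and `error.json` are hypothetical, and the usage line assumes `jq` is installed.

```bash
# Hypothetical helper: map an error code ($1) to an illustrative action category.
write_error_action() {
  case "$1" in
    # Fix the key, the body or connection, or the request origin, then resend.
    cmek_key_disabled | request_body_timeout | sandbox_egress_restricted)
      echo "fix-and-resend" ;;
    # Remove or free a document first (blocked if the history limit is also reached).
    settings_document_limit_exceeded)
      echo "free-a-document" ;;
    # Contact support, or clear the settings if they are no longer needed.
    cmek_feature_unsupported)
      echo "support-or-clear" ;;
    # Nothing in the API or claude.ai lowers the count.
    settings_history_limit_exceeded)
      echo "support" ;;
    *)
      echo "general-http-error" ;;
  esac
}

# Usage: write_error_action "$(jq -r '.error.details.error_code // empty' error.json)"
```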

### Example

```bash
curl https://api.anthropic.com/v1/organizations/claude_code/managed_settings/rbac_group_default \
    -H 'Content-Type: application/json' \
    -H 'anthropic-version: 2026-10-21' \
    -H 'anthropic-beta: ce-claude-code-managed-settings-2026-10-06' \
    -H "Authorization: Bearer $ANTHROPIC_API_KEY" \
    -d '{
          "settings": {
            "permissions": {
              "deny": [
                "Read(./.env)"
              ]
            }
          }
        }'
```

#### Response (200)

```json
{
  "settings": {
    "foo": "bar"
  },
  "type": "claude_code_rbac_group_default_managed_settings",
  "updated_at": "2019-12-27T18:11:19.117Z"
}
```
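
The same request clears the default settings when `settings` is `null`. A minimal sketch, wrapped in a hypothetical function so that nothing is cleared until it is called.

```bash
# Hypothetical helper: clear the default settings by sending an explicit null.
clear_default_settings() {
  curl https://api.anthropic.com/v1/organizations/claude_code/managed_settings/rbac_group_default \
      -H 'Content-Type: application/json' \
      -H 'anthropic-version: 2026-10-21' \
      -H 'anthropic-beta: ce-claude-code-managed-settings-2026-10-06' \
      -H "Authorization: Bearer $ANTHROPIC_API_KEY" \
      -d '{"settings": null}'
}

# Usage: clear_default_settings
```

Going by the field descriptions, both `settings` and `updated_at` should be `null` once the default is cleared.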

## Domain types

### Beta Claude Code RBAC Group Default Managed Settings

- `BetaClaudeCodeRBACGroupDefaultManagedSettings object`

  - `type: "claude_code_rbac_group_default_managed_settings"`

    Always `claude_code_rbac_group_default_managed_settings`.

    default: claude_code_rbac_group_default_managed_settings

  - `settings: map[unknown] or null`

    The default settings document, or `null` if none are set or the document can no longer be read. To tell these cases apart, check `updated_at`: it is `null` only when none are set. An unreadable document is returned as `null` until it is replaced.

  - `updated_at: string or null`

    When the default settings last changed, in RFC 3339 format, or `null` if none are set.

    format: date-time