---
title: RBAC Groups
url: https://platform.claude.com/docs/en/api/beta/organization/rbac_groups
---

# RBAC Groups

## Create RBAC Group

**POST** `/v1/organizations/rbac_groups`

Create an RBAC Group in the Claude Enterprise tenant. Groups created via the API have source type `"direct"`.

The RBAC Groups API is available to Claude Enterprise organizations only.

### Headers

- `"anthropic-version": optional string`

  The version of the Claude API you want to use.

  Read more about [versioning and our version history](https://platform.claude.com/docs/en/api/versioning?sdk=http).

### Body parameters

- `name: string`

  Name of the RBAC Group. Names are not required to be unique.

  minLength: 1, maxLength: 255

### Returns

- `BetaRBACGroup object`

  - `type: "rbac_group"`

    Object type.

    For RBAC Groups, this is always `"rbac_group"`.

    default: rbac_group

  - `id: string`

    ID of the RBAC Group.

  - `created_at: string`

    RFC 3339 timestamp of when the RBAC Group was created.

    format: date-time

  - `name: string`

    Name of the RBAC Group. Names are not required to be unique.

  - `role_ids: array of string or null`

    RBAC Role IDs attached to this RBAC Group. Role attachment is managed in the admin settings and is read-only in this API. `null` means role data was temporarily unavailable, not that the list is empty; retry to tell the two cases apart.

  - `source_type: "direct" or "scim"`

    How the RBAC Group was created: `"direct"` for groups created directly (for example, in the organization's admin settings), `"scim"` for groups provisioned by the identity provider.

    - `"direct"`

    - `"scim"`

  - `updated_at: string`

    RFC 3339 timestamp of when the RBAC Group was last updated.

    format: date-time

### Errors

Any method can also return the general [HTTP errors](https://platform.claude.com/docs/en/api/errors?sdk=http).

Each code below is the value of `error.details.error_code` in the response body.

- `sandbox_egress_restricted` (HTTP status 403)

  The request came from a Claude sandbox with restricted network access, and such sandboxes are not allowed to make this request. Send it from outside the sandbox, or from a sandbox with unrestricted network access.

### Example

```bash
curl https://api.anthropic.com/v1/organizations/rbac_groups \
    -H 'Content-Type: application/json' \
    -H 'anthropic-version: 2026-10-21' \
    -H "Authorization: Bearer $ANTHROPIC_API_KEY" \
    -d '{
          "name": "Engineering"
        }'
```

#### Response (200)

```json
{
  "id": "rbac_group_012rppKaSVsmTo6NqRDXQXNF",
  "created_at": "2024-10-30T23:58:27.427722Z",
  "name": "Engineering",
  "role_ids": [
    "rbac_role_016J8xVtKpDq3Wy9ZmN2hR4s"
  ],
  "source_type": "direct",
  "type": "rbac_group",
  "updated_at": "2024-10-30T23:58:27.427722Z"
}
```
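
A script that creates groups can check the documented length limits on `name` before sending the request. The following is a minimal sketch: `create_rbac_group` is a hypothetical helper, it assumes the name contains no control characters such as newlines, and it reads the ID with `sed` to avoid extra dependencies (a JSON parser such as `jq` would be sturdier).

```bash
# Hypothetical helper: create an RBAC Group and print its ID.
create_rbac_group() {
  local name="$1" escaped response

  # `name` must be 1 to 255 characters (counted here in the current locale).
  if [ "${#name}" -lt 1 ] || [ "${#name}" -gt 255 ]; then
    echo "name must be 1 to 255 characters" >&2
    return 1
  fi

  # Escape backslashes and double quotes so the body stays valid JSON.
  # Assumption: the name contains no control characters.
  escaped=$(printf '%s' "$name" | sed 's/[\\"]/\\&/g')

  # --fail makes curl exit non-zero on HTTP 4xx and 5xx responses.
  response=$(curl -sS --fail https://api.anthropic.com/v1/organizations/rbac_groups \
      -H 'Content-Type: application/json' \
      -H 'anthropic-version: 2026-10-21' \
      -H "Authorization: Bearer $ANTHROPIC_API_KEY" \
      -d "{\"name\": \"$escaped\"}") || return 1

  # Print the value of the "id" field.
  printf '%s\n' "$response" | sed -n 's/.*"id": *"\([^"]*\)".*/\1/p'
}
```

For example, `RBAC_GROUP_ID=$(create_rbac_group "Engineering")` captures the new ID. Because names are not unique, repeating the call would likely create a second group with the same name, so the ID is the safer value to store.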

## List RBAC Groups

**GET** `/v1/organizations/rbac_groups`

List RBAC Groups in the Claude Enterprise tenant.

The RBAC Groups API is available to Claude Enterprise organizations only.

### Query parameters

- `limit: optional number`

  Number of items to return per page.

  Defaults to `20`. Ranges from `1` to `1000`.

  default: 20, minimum: 1, maximum: 1000

- `page: optional string`

  Optionally set to the `next_page` token from the previous response.

### Headers

- `"anthropic-version": optional string`

  The version of the Claude API you want to use.

  Read more about [versioning and our version history](https://platform.claude.com/docs/en/api/versioning?sdk=http).

### Returns

- `data: array of BetaRBACGroup`

  - `type: "rbac_group"`

    Object type.

    For RBAC Groups, this is always `"rbac_group"`.

    default: rbac_group

  - `id: string`

    ID of the RBAC Group.

  - `created_at: string`

    RFC 3339 timestamp of when the RBAC Group was created.

    format: date-time

  - `name: string`

    Name of the RBAC Group. Names are not required to be unique.

  - `role_ids: array of string or null`

    RBAC Role IDs attached to this RBAC Group. Role attachment is managed in the admin settings and is read-only in this API. `null` means role data was temporarily unavailable, not that the list is empty; retry to tell the two cases apart.

  - `source_type: "direct" or "scim"`

    How the RBAC Group was created: `"direct"` for groups created directly (for example, in the organization's admin settings), `"scim"` for groups provisioned by the identity provider.

    - `"direct"`

    - `"scim"`

  - `updated_at: string`

    RFC 3339 timestamp of when the RBAC Group was last updated.

    format: date-time

- `has_more: boolean`

  Indicates whether there are more results in the requested page direction.

- `next_page: string or null`

  Token to pass as `page` in the next request to retrieve the next page of data.

### Example

```bash
curl https://api.anthropic.com/v1/organizations/rbac_groups \
    -H 'anthropic-version: 2026-10-21' \
    -H "Authorization: Bearer $ANTHROPIC_API_KEY"
```

#### Response (200)

```json
{
  "data": [
    {
      "id": "rbac_group_012rppKaSVsmTo6NqRDXQXNF",
      "created_at": "2024-10-30T23:58:27.427722Z",
      "name": "Engineering",
      "role_ids": [
        "rbac_role_016J8xVtKpDq3Wy9ZmN2hR4s"
      ],
      "source_type": "direct",
      "type": "rbac_group",
      "updated_at": "2024-10-30T23:58:27.427722Z"
    }
  ],
  "has_more": false,
  "next_page": "eyJjdXJzb3IiOiAicmJhY19ncm91cF8wMSJ9"
}
```
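
One response holds at most `limit` groups, so listing all of them means passing each `next_page` token back as `page`. The following is a minimal sketch of that loop: `list_all_rbac_group_ids` is a hypothetical helper, it assumes `has_more` is the signal to stop, and it uses `sed` in place of a JSON parser.

```bash
# Hypothetical helper: print the ID of every RBAC Group, one per line.
list_all_rbac_group_ids() {
  local page="" response
  while :; do
    # -G sends the --data-urlencode values as query parameters.
    # The `page` parameter is added only once a token is available.
    response=$(curl -sS --fail -G https://api.anthropic.com/v1/organizations/rbac_groups \
        --data-urlencode 'limit=1000' \
        ${page:+--data-urlencode "page=$page"} \
        -H 'anthropic-version: 2026-10-21' \
        -H "Authorization: Bearer $ANTHROPIC_API_KEY") || return 1

    # Split on commas so compact JSON also has one field per line.
    printf '%s\n' "$response" | tr ',' '\n' |
      sed -n 's/.*"id": *"\([^"]*\)".*/\1/p'

    # Assumption: `has_more` decides whether another page exists.
    case "$response" in
      *'"has_more": true'* | *'"has_more":true'*) ;;
      *) break ;;
    esac

    page=$(printf '%s\n' "$response" |
      sed -n 's/.*"next_page": *"\([^"]*\)".*/\1/p')
    # Stop rather than loop forever if no token was returned.
    [ -n "$page" ] || break
  done
}
```

The loop checks `has_more` before it reads `next_page` because the sample response carries a token even though `has_more` is `false`.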

## Get RBAC Group

**GET** `/v1/organizations/rbac_groups/{rbac_group_id}`

Retrieve an RBAC Group by ID.

The RBAC Groups API is available to Claude Enterprise organizations only.

### Path parameters

- `rbac_group_id: string`

  ID of the RBAC Group.

### Headers

- `"anthropic-version": optional string`

  The version of the Claude API you want to use.

  Read more about [versioning and our version history](https://platform.claude.com/docs/en/api/versioning?sdk=http).

### Returns

- `BetaRBACGroup object`

  - `type: "rbac_group"`

    Object type.

    For RBAC Groups, this is always `"rbac_group"`.

    default: rbac_group

  - `id: string`

    ID of the RBAC Group.

  - `created_at: string`

    RFC 3339 timestamp of when the RBAC Group was created.

    format: date-time

  - `name: string`

    Name of the RBAC Group. Names are not required to be unique.

  - `role_ids: array of string or null`

    RBAC Role IDs attached to this RBAC Group. Role attachment is managed in the admin settings and is read-only in this API. `null` means role data was temporarily unavailable, not that the list is empty; retry to tell the two cases apart.

  - `source_type: "direct" or "scim"`

    How the RBAC Group was created: `"direct"` for groups created directly (for example, in the organization's admin settings), `"scim"` for groups provisioned by the identity provider.

    - `"direct"`

    - `"scim"`

  - `updated_at: string`

    RFC 3339 timestamp of when the RBAC Group was last updated.

    format: date-time

### Example

```bash
curl https://api.anthropic.com/v1/organizations/rbac_groups/$RBAC_GROUP_ID \
    -H 'anthropic-version: 2026-10-21' \
    -H "Authorization: Bearer $ANTHROPIC_API_KEY"
```

#### Response (200)

```json
{
  "id": "rbac_group_012rppKaSVsmTo6NqRDXQXNF",
  "created_at": "2024-10-30T23:58:27.427722Z",
  "name": "Engineering",
  "role_ids": [
    "rbac_role_016J8xVtKpDq3Wy9ZmN2hR4s"
  ],
  "source_type": "direct",
  "type": "rbac_group",
  "updated_at": "2024-10-30T23:58:27.427722Z"
}
```
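
Since `role_ids: null` means the role data was unavailable, a caller should not treat it as "no roles". The following is a minimal sketch of the retry: `get_rbac_group_role_ids` is a hypothetical helper, and the three attempts, the delays, and the exit codes are illustrative assumptions rather than documented values.

```bash
# Hypothetical helper: print a group's role IDs, one per line.
# Returns 0 on success (no output for an empty list), 1 if the request
# failed, and 2 if `role_ids` was still null after the last attempt.
get_rbac_group_role_ids() {
  local group_id="$1" attempt response flat
  # Assumption: three attempts with a 1 s and then a 2 s pause are enough.
  for attempt in 1 2 3; do
    response=$(curl -sS --fail "https://api.anthropic.com/v1/organizations/rbac_groups/$group_id" \
        -H 'anthropic-version: 2026-10-21' \
        -H "Authorization: Bearer $ANTHROPIC_API_KEY") || return 1

    case "$response" in
      *'"role_ids": null'* | *'"role_ids":null'*)
        # Role data is unavailable: pause unless this was the last attempt.
        if [ "$attempt" -lt 3 ]; then sleep "$attempt"; fi
        ;;
      *)
        # Join the JSON into one line, keep the array contents, then
        # split on commas and drop quotes, spaces, and empty lines.
        flat=$(printf '%s' "$response" | tr -d '\n')
        printf '%s\n' "$flat" |
          sed -n 's/.*"role_ids": *\[\([^]]*\)\].*/\1/p' |
          tr ',' '\n' | tr -d ' "' | sed '/^$/d'
        return 0
        ;;
    esac
  done
  echo "role data unavailable for $group_id" >&2
  return 2
}
```

The separate exit code lets the caller distinguish a group with no roles (status 0, empty output) from a group whose roles are unknown (status 2).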

## Update RBAC Group

**POST** `/v1/organizations/rbac_groups/{rbac_group_id}`

Update an RBAC Group's name. Groups provisioned by an identity provider (source type `"scim"`) cannot be modified via the API.

The RBAC Groups API is available to Claude Enterprise organizations only.

### Path parameters

- `rbac_group_id: string`

  ID of the RBAC Group.

### Headers

- `"anthropic-version": optional string`

  The version of the Claude API you want to use.

  Read more about [versioning and our version history](https://platform.claude.com/docs/en/api/versioning?sdk=http).

### Body parameters

- `name: optional string or null`

  Name of the RBAC Group. Names are not required to be unique.

  minLength: 1, maxLength: 255

### Returns

- `BetaRBACGroup object`

  - `type: "rbac_group"`

    Object type.

    For RBAC Groups, this is always `"rbac_group"`.

    default: rbac_group

  - `id: string`

    ID of the RBAC Group.

  - `created_at: string`

    RFC 3339 timestamp of when the RBAC Group was created.

    format: date-time

  - `name: string`

    Name of the RBAC Group. Names are not required to be unique.

  - `role_ids: array of string or null`

    RBAC Role IDs attached to this RBAC Group. Role attachment is managed in the admin settings and is read-only in this API. `null` means role data was temporarily unavailable, not that the list is empty; retry to tell the two cases apart.

  - `source_type: "direct" or "scim"`

    How the RBAC Group was created: `"direct"` for groups created directly (for example, in the organization's admin settings), `"scim"` for groups provisioned by the identity provider.

    - `"direct"`

    - `"scim"`

  - `updated_at: string`

    RFC 3339 timestamp of when the RBAC Group was last updated.

    format: date-time

### Errors

Any method can also return the general [HTTP errors](https://platform.claude.com/docs/en/api/errors?sdk=http).

Each code below is the value of `error.details.error_code` in the response body.

- `sandbox_egress_restricted` (HTTP status 403)

  The request came from a Claude sandbox with restricted network access, and such sandboxes are not allowed to make this request. Send it from outside the sandbox, or from a sandbox with unrestricted network access.

### Example

```bash
curl https://api.anthropic.com/v1/organizations/rbac_groups/$RBAC_GROUP_ID \
    -H 'Content-Type: application/json' \
    -H 'anthropic-version: 2026-10-21' \
    -H "Authorization: Bearer $ANTHROPIC_API_KEY" \
    -d '{
          "name": "Engineering"
        }'
```

#### Response (200)

```json
{
  "id": "rbac_group_012rppKaSVsmTo6NqRDXQXNF",
  "created_at": "2024-10-30T23:58:27.427722Z",
  "name": "Engineering",
  "role_ids": [
    "rbac_role_016J8xVtKpDq3Wy9ZmN2hR4s"
  ],
  "source_type": "direct",
  "type": "rbac_group",
  "updated_at": "2024-10-30T23:58:27.427722Z"
}
```
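
Because `"scim"` groups cannot be modified via the API, a script can read `source_type` first and skip the update with a clear message. The following is a minimal sketch: `rename_rbac_group` is a hypothetical helper, and it assumes the new name is within the length limits and contains no control characters.

```bash
# Hypothetical helper: rename a group only if its source type is "direct".
rename_rbac_group() {
  local group_id="$1" new_name="$2" url group source_type escaped
  url="https://api.anthropic.com/v1/organizations/rbac_groups/$group_id"

  # Fetch the group to learn how it was created.
  group=$(curl -sS --fail "$url" \
      -H 'anthropic-version: 2026-10-21' \
      -H "Authorization: Bearer $ANTHROPIC_API_KEY") || return 1
  source_type=$(printf '%s\n' "$group" |
    sed -n 's/.*"source_type": *"\([^"]*\)".*/\1/p')

  if [ "$source_type" != "direct" ]; then
    echo "skipping $group_id: source type is '$source_type'" >&2
    return 2
  fi

  # Escape backslashes and double quotes for the JSON body.
  # Assumption: the name contains no control characters.
  escaped=$(printf '%s' "$new_name" | sed 's/[\\"]/\\&/g')

  # -d makes curl send a POST; the updated group is printed to stdout.
  curl -sS --fail "$url" \
      -H 'Content-Type: application/json' \
      -H 'anthropic-version: 2026-10-21' \
      -H "Authorization: Bearer $ANTHROPIC_API_KEY" \
      -d "{\"name\": \"$escaped\"}"
}
```

Testing for `"direct"` rather than against `"scim"` means the helper also skips the update when the source type could not be read.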

## Delete RBAC Group

**DELETE** `/v1/organizations/rbac_groups/{rbac_group_id}`

Delete an RBAC Group. Groups provisioned by an identity provider (source type `"scim"`) cannot be deleted via the API while a directory is connected.

The RBAC Groups API is available to Claude Enterprise organizations only.

### Path parameters

- `rbac_group_id: string`

  ID of the RBAC Group.

### Headers

- `"anthropic-version": optional string`

  The version of the Claude API you want to use.

  Read more about [versioning and our version history](https://platform.claude.com/docs/en/api/versioning?sdk=http).

### Returns

- `BetaDeletedRBACGroup object`

  - `type: "rbac_group_deleted"`

    Deleted object type.

    For RBAC Groups, this is always `"rbac_group_deleted"`.

    default: rbac_group_deleted

  - `rbac_group_id: string`

    ID of the RBAC Group.

  - `id: string`

    **Deprecated**: Use `rbac_group_id` instead; `id` always has the same value.

    ID of the RBAC Group.

### Errors

Any method can also return the general [HTTP errors](https://platform.claude.com/docs/en/api/errors?sdk=http).

Each code below is the value of `error.details.error_code` in the response body.

- `rbac_group_grants_owner_access` (HTTP status 400)

  A role attached to an RBAC Group in the request grants owner access, so this API does not add members to that group (directly or through an invite), remove its members, or delete it. Make the change in the organization's admin settings in Claude.

- `rbac_group_owner_access_unconfirmed` (HTTP status 400)

  The API could not finish checking whether an RBAC Group in the request grants owner access, so it made no change. Retrying the same request will not help. Make the change in the organization's admin settings in Claude.

- `sandbox_egress_restricted` (HTTP status 403)

  The request came from a Claude sandbox with restricted network access, and such sandboxes are not allowed to make this request. Send it from outside the sandbox, or from a sandbox with unrestricted network access.

### Example

```bash
curl https://api.anthropic.com/v1/organizations/rbac_groups/$RBAC_GROUP_ID \
    -X DELETE \
    -H 'anthropic-version: 2026-10-21' \
    -H "Authorization: Bearer $ANTHROPIC_API_KEY"
```

#### Response (200)

```json
{
  "id": "rbac_group_012rppKaSVsmTo6NqRDXQXNF",
  "rbac_group_id": "rbac_group_012rppKaSVsmTo6NqRDXQXNF",
  "type": "rbac_group_deleted"
}
```
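
The error codes for this method call for different follow-up actions, so a caller can branch on the HTTP status together with `error.details.error_code`. The following is a minimal sketch: `delete_rbac_group` and its exit codes are hypothetical, and it assumes `error_code` appears at most once in the response body.

```bash
# Hypothetical helper: delete a group and print its ID on success.
# Returns 2 (use admin settings), 3 (restricted sandbox), or 1 (other error).
delete_rbac_group() {
  local group_id="$1" response status code

  # No --fail here, so the error body is kept. -w appends the HTTP status
  # as the last line of the output.
  response=$(curl -sS -w '\n%{http_code}' -X DELETE \
      "https://api.anthropic.com/v1/organizations/rbac_groups/$group_id" \
      -H 'anthropic-version: 2026-10-21' \
      -H "Authorization: Bearer $ANTHROPIC_API_KEY") || return 1

  status=$(printf '%s\n' "$response" | tail -n 1)
  # Assumption: "error_code" appears at most once in the body.
  code=$(printf '%s\n' "$response" |
    sed -n 's/.*"error_code": *"\([^"]*\)".*/\1/p')

  case "$status:$code" in
    200:*)
      # Read `rbac_group_id`, since `id` is deprecated on this object.
      printf '%s\n' "$response" |
        sed -n 's/.*"rbac_group_id": *"\([^"]*\)".*/\1/p'
      ;;
    400:rbac_group_grants_owner_access | 400:rbac_group_owner_access_unconfirmed)
      echo "$code: make the change in the admin settings" >&2
      return 2
      ;;
    403:sandbox_egress_restricted)
      echo "$code: send the request from outside the sandbox" >&2
      return 3
      ;;
    *)
      echo "delete failed with HTTP $status $code" >&2
      return 1
      ;;
  esac
}
```

Both owner-access codes share one branch because the remedy is the same and neither is resolved through this API.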

## Domain types

### Beta Deleted RBAC Group

- `BetaDeletedRBACGroup object`

  - `type: "rbac_group_deleted"`

    Deleted object type.

    For RBAC Groups, this is always `"rbac_group_deleted"`.

    default: rbac_group_deleted

  - `rbac_group_id: string`

    ID of the RBAC Group.

  - `id: string`

    **Deprecated**: Use `rbac_group_id` instead; `id` always has the same value.

    ID of the RBAC Group.

### Beta RBAC Group

- `BetaRBACGroup object`

  - `type: "rbac_group"`

    Object type.

    For RBAC Groups, this is always `"rbac_group"`.

    default: rbac_group

  - `id: string`

    ID of the RBAC Group.

  - `created_at: string`

    RFC 3339 timestamp of when the RBAC Group was created.

    format: date-time

  - `name: string`

    Name of the RBAC Group. Names are not required to be unique.

  - `role_ids: array of string or null`

    RBAC Role IDs attached to this RBAC Group. Role attachment is managed in the admin settings and is read-only in this API. `null` means role data was temporarily unavailable, not that the list is empty; retry to tell the two cases apart.

  - `source_type: "direct" or "scim"`

    How the RBAC Group was created: `"direct"` for groups created directly (for example, in the organization's admin settings), `"scim"` for groups provisioned by the identity provider.

    - `"direct"`

    - `"scim"`

  - `updated_at: string`

    RFC 3339 timestamp of when the RBAC Group was last updated.

    format: date-time

### Beta RBAC Group Not Found Error Details

- `BetaRBACGroupNotFoundErrorDetails object`

  - `error_code: "rbac_group_not_found"`

## Errors

### rbac_group_not_found

HTTP status 404

- `error_code: "rbac_group_not_found"`

  The RBAC Group is not one of the organization's groups.

  - `details: BetaRBACGroupNotFoundErrorDetails`

    - `error_code: "rbac_group_not_found"`

## RBAC Groups › Members

### List RBAC Group Members

**GET** `/v1/organizations/rbac_groups/{rbac_group_id}/members`

List members of an RBAC Group.

The RBAC Groups API is available to Claude Enterprise organizations only.

#### Path parameters

- `rbac_group_id: string`

  ID of the RBAC Group.

#### Query parameters

- `limit: optional number`

  Number of items to return per page.

  Defaults to `20`. Ranges from `1` to `1000`.

  default: 20, minimum: 1, maximum: 1000

- `page: optional string`

  Optionally set to the `next_page` token from the previous response.

#### Headers

- `"anthropic-version": optional string`

  The version of the Claude API you want to use.

  Read more about [versioning and our version history](https://platform.claude.com/docs/en/api/versioning?sdk=http).

#### Returns

- `data: array of BetaRBACGroupMember`

  - `type: "rbac_group_member"`

    Object type.

    For RBAC Group Members, this is always `"rbac_group_member"`.

    default: rbac_group_member

  - `created_at: string`

    RFC 3339 timestamp of when the User was added to the RBAC Group.

    format: date-time

  - `email: string`

    Email of the User.

  - `rbac_group_id: string`

    ID of the RBAC Group.

  - `user_id: string`

    ID of the User.

- `has_more: boolean`

  Indicates whether there are more results in the requested page direction.

- `next_page: string or null`

  Token to pass as `page` in the next request to retrieve the next page of data.

#### Example

```bash
curl https://api.anthropic.com/v1/organizations/rbac_groups/$RBAC_GROUP_ID/members \
    -H 'anthropic-version: 2026-10-21' \
    -H "Authorization: Bearer $ANTHROPIC_API_KEY"
```

##### Response (200)

```json
{
  "data": [
    {
      "created_at": "2024-10-30T23:58:27.427722Z",
      "email": "user@example.com",
      "rbac_group_id": "rbac_group_012rppKaSVsmTo6NqRDXQXNF",
      "type": "rbac_group_member",
      "user_id": "user_01WxYzAbCdEfGhJkMnPqRsTu"
    }
  ],
  "has_more": false,
  "next_page": "eyJjdXJzb3IiOiAicmJhY19ncm91cF8wMSJ9"
}
```
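
The query parameters listed for this method do not include a user filter, so one way to check membership is to scan the pages for a `user_id`. The following is a minimal sketch: `is_rbac_group_member` and its exit codes are hypothetical, and it assumes `has_more` is the signal to stop.

```bash
# Hypothetical helper. Returns 0 if the user is a member, 1 if not,
# and 2 if a request failed.
is_rbac_group_member() {
  local group_id="$1" user_id="$2" page="" response
  while :; do
    # The `page` parameter is added only once a token is available.
    response=$(curl -sS --fail -G \
        "https://api.anthropic.com/v1/organizations/rbac_groups/$group_id/members" \
        --data-urlencode 'limit=1000' \
        ${page:+--data-urlencode "page=$page"} \
        -H 'anthropic-version: 2026-10-21' \
        -H "Authorization: Bearer $ANTHROPIC_API_KEY") || return 2

    # List this page's user IDs and look for an exact, whole-line match.
    if printf '%s\n' "$response" | tr ',' '\n' |
        sed -n 's/.*"user_id": *"\([^"]*\)".*/\1/p' |
        grep -xF -- "$user_id" > /dev/null; then
      return 0
    fi

    # Assumption: `has_more` decides whether another page exists.
    case "$response" in
      *'"has_more": true'* | *'"has_more":true'*) ;;
      *) return 1 ;;
    esac

    page=$(printf '%s\n' "$response" |
      sed -n 's/.*"next_page": *"\([^"]*\)".*/\1/p')
    # More results were promised but no token arrived: treat as a failure.
    [ -n "$page" ] || return 2
  done
}
```

For example, `is_rbac_group_member "$RBAC_GROUP_ID" "$USER_ID" && echo "member"` stops requesting pages as soon as the user is found.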

### Add RBAC Group Member

**POST** `/v1/organizations/rbac_groups/{rbac_group_id}/members`

Add a User to an RBAC Group. Membership of groups provisioned by an identity provider (source type `"scim"`) cannot be modified via the API.

The RBAC Groups API is available to Claude Enterprise organizations only.

#### Path parameters

- `rbac_group_id: string`

  ID of the RBAC Group.

#### Headers

- `"anthropic-version": optional string`

  The version of the Claude API you want to use.

  Read more about [versioning and our version history](https://platform.claude.com/docs/en/api/versioning?sdk=http).

#### Body parameters

- `user_id: string`

  ID of the User.

#### Returns

- `BetaRBACGroupMember object`

  - `type: "rbac_group_member"`

    Object type.

    For RBAC Group Members, this is always `"rbac_group_member"`.

    default: rbac_group_member

  - `created_at: string`

    RFC 3339 timestamp of when the User was added to the RBAC Group.

    format: date-time

  - `email: string`

    Email of the User.

  - `rbac_group_id: string`

    ID of the RBAC Group.

  - `user_id: string`

    ID of the User.

#### Errors

Any method can also return the general [HTTP errors](https://platform.claude.com/docs/en/api/errors?sdk=http).

Each code below is the value of `error.details.error_code` in the response body.

- `rbac_group_grants_owner_access` (HTTP status 400)

  A role attached to an RBAC Group in the request grants owner access, so this API does not add members to that group (directly or through an invite), remove its members, or delete it. Make the change in the organization's admin settings in Claude.

- `rbac_group_owner_access_unconfirmed` (HTTP status 400)

  The API could not finish checking whether an RBAC Group in the request grants owner access, so it made no change. Retrying the same request will not help. Make the change in the organization's admin settings in Claude.

- `sandbox_egress_restricted` (HTTP status 403)

  The request came from a Claude sandbox with restricted network access, and such sandboxes are not allowed to make this request. Send it from outside the sandbox, or from a sandbox with unrestricted network access.

#### Example

```bash
curl https://api.anthropic.com/v1/organizations/rbac_groups/$RBAC_GROUP_ID/members \
    -H 'Content-Type: application/json' \
    -H 'anthropic-version: 2026-10-21' \
    -H "Authorization: Bearer $ANTHROPIC_API_KEY" \
    -d '{
          "user_id": "user_01WxYzAbCdEfGhJkMnPqRsTu"
        }'
```

##### Response (200)

```json
{
  "created_at": "2024-10-30T23:58:27.427722Z",
  "email": "user@example.com",
  "rbac_group_id": "rbac_group_012rppKaSVsmTo6NqRDXQXNF",
  "type": "rbac_group_member",
  "user_id": "user_01WxYzAbCdEfGhJkMnPqRsTu"
}
```
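
The request body takes a single `user_id`, so adding several users means one request per user. The following is a minimal sketch: `add_rbac_group_members` and its exit codes are hypothetical. It stops on the three listed codes, and it reports any other failure and continues with the next user.

```bash
# Hypothetical helper: add_rbac_group_members GROUP_ID USER_ID...
# Returns 0 if every add succeeded, 1 if some failed, 2 if it stopped early.
add_rbac_group_members() {
  local group_id="$1" user_id response status code failed=0
  shift
  for user_id in "$@"; do
    # -w appends the HTTP status as the last line of the output.
    response=$(curl -sS -w '\n%{http_code}' \
        "https://api.anthropic.com/v1/organizations/rbac_groups/$group_id/members" \
        -H 'Content-Type: application/json' \
        -H 'anthropic-version: 2026-10-21' \
        -H "Authorization: Bearer $ANTHROPIC_API_KEY" \
        -d "{\"user_id\": \"$user_id\"}") || return 2

    status=$(printf '%s\n' "$response" | tail -n 1)
    code=$(printf '%s\n' "$response" |
      sed -n 's/.*"error_code": *"\([^"]*\)".*/\1/p')

    case "$status:$code" in
      200:*)
        echo "added $user_id"
        ;;
      *:rbac_group_grants_owner_access | *:rbac_group_owner_access_unconfirmed | *:sandbox_egress_restricted)
        # These codes concern the group or the caller, not the user.
        echo "stopping at $user_id: $code" >&2
        return 2
        ;;
      *)
        # Report any other failure and continue with the next user.
        echo "could not add $user_id: HTTP $status $code" >&2
        failed=1
        ;;
    esac
  done
  return "$failed"
}
```

Stopping on the listed codes avoids sending further requests that would probably fail for the same reason.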

### Remove RBAC Group Member

**DELETE** `/v1/organizations/rbac_groups/{rbac_group_id}/members/{user_id}`

Remove a User from an RBAC Group. Membership of groups provisioned by an identity provider (source type `"scim"`) cannot be modified via the API.

The RBAC Groups API is available to Claude Enterprise organizations only.

#### Path parameters

- `rbac_group_id: string`

  ID of the RBAC Group.

- `user_id: string`

  ID of the User.

#### Headers

- `"anthropic-version": optional string`

  The version of the Claude API you want to use.

  Read more about [versioning and our version history](https://platform.claude.com/docs/en/api/versioning?sdk=http).

#### Returns

- `BetaDeletedRBACGroupMember object`

  - `type: "rbac_group_member_deleted"`

    Deleted object type.

    For RBAC Group Members, this is always `"rbac_group_member_deleted"`.

    default: rbac_group_member_deleted

  - `rbac_group_id: string`

    ID of the RBAC Group.

  - `user_id: string`

    ID of the User.

#### Errors

Any method can also return the general [HTTP errors](https://platform.claude.com/docs/en/api/errors?sdk=http).

Each code below is the value of `error.details.error_code` in the response body.

- `rbac_group_grants_owner_access` (HTTP status 400)

  A role attached to an RBAC Group in the request grants owner access, so this API does not add members to that group (directly or through an invite), remove its members, or delete it. Make the change in the organization's admin settings in Claude.

- `rbac_group_owner_access_unconfirmed` (HTTP status 400)

  The API could not finish checking whether an RBAC Group in the request grants owner access, so it made no change. Retrying the same request will not help. Make the change in the organization's admin settings in Claude.

- `sandbox_egress_restricted` (HTTP status 403)

  The request came from a Claude sandbox with restricted network access, and such sandboxes are not allowed to make this request. Send it from outside the sandbox, or from a sandbox with unrestricted network access.

#### Example

```bash
curl https://api.anthropic.com/v1/organizations/rbac_groups/$RBAC_GROUP_ID/members/$USER_ID \
    -X DELETE \
    -H 'anthropic-version: 2026-10-21' \
    -H "Authorization: Bearer $ANTHROPIC_API_KEY"
```

##### Response (200)

```json
{
  "rbac_group_id": "rbac_group_012rppKaSVsmTo6NqRDXQXNF",
  "type": "rbac_group_member_deleted",
  "user_id": "user_01WxYzAbCdEfGhJkMnPqRsTu"
}
```
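
The add and remove methods can be combined to move a User from one group to another. The following is a minimal sketch: `move_rbac_group_member` and its exit codes are hypothetical, and it assumes both groups have source type `"direct"` and that a User may briefly belong to both.

```bash
# Hypothetical helper: move a user between two groups.
# Returns 1 if the add failed and 2 if only the removal failed.
move_rbac_group_member() {
  local user_id="$1" from_group="$2" to_group="$3" base response
  base="https://api.anthropic.com/v1/organizations/rbac_groups"

  # Assumption: the user may belong to both groups between the two calls.
  # Add first, so a failure here leaves the original membership in place.
  curl -sS --fail "$base/$to_group/members" \
      -H 'Content-Type: application/json' \
      -H 'anthropic-version: 2026-10-21' \
      -H "Authorization: Bearer $ANTHROPIC_API_KEY" \
      -d "{\"user_id\": \"$user_id\"}" > /dev/null || return 1

  response=$(curl -sS --fail -X DELETE "$base/$from_group/members/$user_id" \
      -H 'anthropic-version: 2026-10-21' \
      -H "Authorization: Bearer $ANTHROPIC_API_KEY") || return 2

  # Confirm the removal by checking the returned object type.
  case "$response" in
    *'"rbac_group_member_deleted"'*) echo "moved $user_id" ;;
    *) return 2 ;;
  esac
}
```

The two calls are separate requests, so status 2 signals that the User may be in both groups and the removal still needs attention.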