---
title: RBAC Groups
url: https://platform.claude.com/docs/en/api/beta/organization/claude_code/managed_settings/rbac_groups
---

# RBAC Groups

## List RBAC Group Claude Code Managed Settings

**GET** `/v1/organizations/claude_code/managed_settings/rbac_groups`

List the RBAC Groups that have Claude Code managed settings, highest precedence first.

Each entry gives the group's status and timestamps, not its settings. The list includes deleted groups that still have settings and leaves out the default settings. If the order changes between pages, the request returns `409`; list again from the first page.

**Accepted credentials:** an organization-level Admin API key with the `read:claude_code_managed_settings` scope.

Every request must include the beta header `anthropic-beta: ce-claude-code-managed-settings-2026-10-06`. A request without it, or from an organization not enabled for this beta, returns `404`. The Claude Code Managed Settings API is in beta and is available to Claude Enterprise organizations only.

### Query parameters

- `limit: optional number`

  Number of items to return per page.

  Defaults to `20`. Ranges from `1` to `100`.

  minimum: 1, maximum: 100

- `page: optional string`

  Optionally set to the `next_page` token from the previous response.

### Headers

- `"anthropic-version": optional string`

  The version of the Claude API you want to use.

  Read more about [versioning and our version history](https://platform.claude.com/docs/en/api/versioning?sdk=http).

- `"anthropic-beta": array of AnthropicBeta`

  This endpoint is in beta: requests must send `ce-claude-code-managed-settings-2026-10-06` in this header.

  - `string`

  - `"computer-use-2024-10-22"`

  - `"computer-use-2025-01-24"`

  - `"output-128k-2025-02-19"`

  - `"mcp-client-2025-04-04"`

  - `"mcp-client-2025-11-20"`

  - `"dev-full-thinking-2025-05-14"`

  - `"interleaved-thinking-2025-05-14"`

  - `"code-execution-2025-05-22"`

  - `"context-1m-2025-08-07"`

  - `"context-management-2025-06-27"`

  - `"model-context-window-exceeded-2025-08-26"`

  - `"fast-mode-2026-02-01"`

  - `"output-300k-2026-03-24"`

  - `"user-profiles-2026-03-24"`

  - `"user-profiles-2026-08-18"`

  - `"user-profiles-2026-09-04"`

  - `"advisor-tool-2026-03-01"`

  - `"managed-agents-2026-04-01"`

  - `"dreaming-2026-04-21"`

  - `"thinking-token-count-2026-05-13"`

  - `"server-side-fallback-2026-06-01"`

  - `"server-side-fallback-2026-07-01"`

  - `"fallback-credit-2026-06-01"`

  - `"fallback-credit-2026-07-01"`

  - `"agent-memory-2026-07-22"`

  - `"mid-conversation-tool-changes-2026-07-01"`

  - `"compact-2026-01-12"`

  - `"computer-use-2025-11-24"`

  - `"mcp-tunnels-2026-06-22"`

  - `"structured-outputs-2025-11-13"`

  - `"task-budgets-2026-03-13"`

  - `"thinking-display-updates-2026-08-18"`

  - `"mid-conversation-output-config-2026-07-01"`

  - `"thinking-binding-controls-2026-08-01"`

  - `"mid-conversation-system-clear-at-2026-08-21"`

  - `"compact-2026-09-04"`

  - `"inline-tools-2026-09-15"`

  - `"mcp-client-2026-09-15"`

  - `"ce-plugins-2026-09-01"`

  - `"spend-limit-reads-2026-09-26"`

  - `"telemetry-destinations-2026-08-11"`

  - `"webhooks-2026-10-07"`

  - `"admin-user-sign-out-2026-10-08"`

  - `"message-threads-2026-08-12"`

  - `"analytics-usage-cost-2026-08-24"`

  - `"experimental-claude-tag-2026-10-21"`

  - `"admin-ip-allowlist-2026-10-22"`

  - `"ce-claude-code-managed-settings-2026-10-06"`

  - `"ce-connectors-2026-09-16"`

  - `"ce-project-tags-2026-10-09"`

  - `"efs-2026-10-01"`

  - `"google-managed-data-controls-2026-09-01"`

  - `"mcp-client-2026-11-21"`

  - `"platform-efs-attestation-2026-11-05"`

  - `"resumption-2026-10-08"`

  - `"thinking-display-titles-2026-12-01"`

  - `"user-profiles-billing-2026-10-01"`

### Returns

- `data: array of BetaClaudeCodeRBACGroupManagedSettingsSummary`

  The RBAC Groups with settings on this page, highest precedence first.

  - `type: "claude_code_rbac_group_managed_settings_summary"`

    Always `claude_code_rbac_group_managed_settings_summary`.

    default: claude_code_rbac_group_managed_settings_summary

  - `created_at: string`

    When the settings document this group uses was first stored, in RFC 3339 format. This can be earlier than when the group got its settings, and it changes if the group gets a different document.

    format: date-time

  - `rbac_group_id: string`

    The RBAC Group's ID, prefixed `rbac_group_`.

  - `rbac_group_status: BetaClaudeCodeRBACGroupStatus`

    Whether the group is still one of the organization's RBAC Groups. Its `type` is `active` if it is, `deleted` if it is not, and `unknown` if that cannot be checked right now. A deleted group's settings stay in `rbac_group_order` but match no member.

    - `BetaClaudeCodeRBACGroupStatusActive object`

      - `type: "active"`

        Always `active`.

        default: active

    - `BetaClaudeCodeRBACGroupStatusDeleted object`

      - `type: "deleted"`

        Always `deleted`.

        default: deleted

    - `BetaClaudeCodeRBACGroupStatusUnknown object`

      - `type: "unknown"`

        Always `unknown`.

        default: unknown

  - `updated_at: string`

    When this group's settings or its position in the order last changed, in RFC 3339 format. Its position changes whenever the number of groups ahead of it changes.

    format: date-time

- `next_page: string or null`

  Token to provide as `page` in the next request to retrieve the next page of data.
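
Because a deleted group's settings stay in `rbac_group_order` but match no member, you may want to find them for cleanup. A minimal sketch, assuming `jq` is installed; the function name `deleted_groups` is hypothetical.

```bash
# Hypothetical helper; assumes jq is installed.
# Reads one list response on stdin and prints the IDs of deleted groups.
deleted_groups() {
  # Match only "deleted"; "unknown" means the status could not be checked.
  jq -r '.data[] | select(.rbac_group_status.type == "deleted") | .rbac_group_id'
}
```

The filter skips `unknown` on purpose, since such a group may still be active.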

### Example

```bash
curl https://api.anthropic.com/v1/organizations/claude_code/managed_settings/rbac_groups \
    -H 'anthropic-version: 2026-10-21' \
    -H 'anthropic-beta: ce-claude-code-managed-settings-2026-10-06' \
    -H "Authorization: Bearer $ANTHROPIC_API_KEY"
```

#### Response (200)

```json
{
  "data": [
    {
      "created_at": "2019-12-27T18:11:19.117Z",
      "rbac_group_id": "rbac_group_012rppKaSVsmTo6NqRDXQXNF",
      "rbac_group_status": {
        "type": "active"
      },
      "type": "claude_code_rbac_group_managed_settings_summary",
      "updated_at": "2019-12-27T18:11:19.117Z"
    }
  ],
  "next_page": "next_page"
}
```
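
To collect every group, follow `next_page` until it is `null` and start over on `409`. A minimal sketch, assuming `curl` and `jq` are installed; the function name `list_rbac_group_ids` and the cap of three restarts are illustrative choices, not part of the API.

```bash
# Hypothetical helper; assumes curl and jq are installed.
# Prints every RBAC Group ID that has settings, highest precedence first.
list_rbac_group_ids() {
  local base="https://api.anthropic.com/v1/organizations/claude_code/managed_settings/rbac_groups"
  local max_restarts=3 # assumption: illustrative cap
  local restarts=0 page="" ids="" resp code body id

  while :; do
    # Build the query parameters; -G sends them in the URL.
    set -- -d limit=100
    if [ -n "$page" ]; then
      set -- "$@" --data-urlencode "page=$page"
    fi

    # -w appends the HTTP status code as the last line of output.
    resp=$(curl -sS -G "$base" "$@" -w '\n%{http_code}' \
      -H 'anthropic-version: 2026-10-21' \
      -H 'anthropic-beta: ce-claude-code-managed-settings-2026-10-06' \
      -H "Authorization: Bearer $ANTHROPIC_API_KEY") || return 1
    code=$(printf '%s\n' "$resp" | tail -n 1)
    body=$(printf '%s\n' "$resp" | sed '$d')

    if [ "$code" = 409 ]; then
      # The order changed: discard partial results and start from the first page.
      restarts=$((restarts + 1))
      if [ "$restarts" -gt "$max_restarts" ]; then
        echo "order kept changing; giving up" >&2
        return 1
      fi
      page=""
      ids=""
      continue
    fi
    if [ "$code" != 200 ]; then
      printf 'HTTP %s: %s\n' "$code" "$body" >&2
      return 1
    fi

    ids="$ids $(printf '%s' "$body" | jq -r '.data[].rbac_group_id')"
    page=$(printf '%s' "$body" | jq -r '.next_page // empty')
    [ -n "$page" ] || break
  done

  # Print only after the last page, so the output reflects a single order.
  for id in $ids; do
    echo "$id"
  done
}
```

Buffering the IDs until the final page avoids printing a mix of the old and new orders.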

## Get RBAC Group Claude Code Managed Settings

**GET** `/v1/organizations/claude_code/managed_settings/rbac_groups/{rbac_group_id}`

Retrieve an RBAC Group's Claude Code managed settings.

**Accepted credentials:** an organization-level Admin API key with the `read:claude_code_managed_settings` scope.

Every request must include the beta header `anthropic-beta: ce-claude-code-managed-settings-2026-10-06`. A request without it, or from an organization not enabled for this beta, returns `404`. The Claude Code Managed Settings API is in beta and is available to Claude Enterprise organizations only.

### Path parameters

- `rbac_group_id: string`

  The RBAC Group's ID, prefixed `rbac_group_`.

### Headers

- `"anthropic-version": optional string`

  The version of the Claude API you want to use.

  Read more about [versioning and our version history](https://platform.claude.com/docs/en/api/versioning?sdk=http).

- `"anthropic-beta": array of AnthropicBeta`

  This endpoint is in beta: requests must send `ce-claude-code-managed-settings-2026-10-06` in this header.

  - `string`

  - `"computer-use-2024-10-22"`

  - `"computer-use-2025-01-24"`

  - `"output-128k-2025-02-19"`

  - `"mcp-client-2025-04-04"`

  - `"mcp-client-2025-11-20"`

  - `"dev-full-thinking-2025-05-14"`

  - `"interleaved-thinking-2025-05-14"`

  - `"code-execution-2025-05-22"`

  - `"context-1m-2025-08-07"`

  - `"context-management-2025-06-27"`

  - `"model-context-window-exceeded-2025-08-26"`

  - `"fast-mode-2026-02-01"`

  - `"output-300k-2026-03-24"`

  - `"user-profiles-2026-03-24"`

  - `"user-profiles-2026-08-18"`

  - `"user-profiles-2026-09-04"`

  - `"advisor-tool-2026-03-01"`

  - `"managed-agents-2026-04-01"`

  - `"dreaming-2026-04-21"`

  - `"thinking-token-count-2026-05-13"`

  - `"server-side-fallback-2026-06-01"`

  - `"server-side-fallback-2026-07-01"`

  - `"fallback-credit-2026-06-01"`

  - `"fallback-credit-2026-07-01"`

  - `"agent-memory-2026-07-22"`

  - `"mid-conversation-tool-changes-2026-07-01"`

  - `"compact-2026-01-12"`

  - `"computer-use-2025-11-24"`

  - `"mcp-tunnels-2026-06-22"`

  - `"structured-outputs-2025-11-13"`

  - `"task-budgets-2026-03-13"`

  - `"thinking-display-updates-2026-08-18"`

  - `"mid-conversation-output-config-2026-07-01"`

  - `"thinking-binding-controls-2026-08-01"`

  - `"mid-conversation-system-clear-at-2026-08-21"`

  - `"compact-2026-09-04"`

  - `"inline-tools-2026-09-15"`

  - `"mcp-client-2026-09-15"`

  - `"ce-plugins-2026-09-01"`

  - `"spend-limit-reads-2026-09-26"`

  - `"telemetry-destinations-2026-08-11"`

  - `"webhooks-2026-10-07"`

  - `"admin-user-sign-out-2026-10-08"`

  - `"message-threads-2026-08-12"`

  - `"analytics-usage-cost-2026-08-24"`

  - `"experimental-claude-tag-2026-10-21"`

  - `"admin-ip-allowlist-2026-10-22"`

  - `"ce-claude-code-managed-settings-2026-10-06"`

  - `"ce-connectors-2026-09-16"`

  - `"ce-project-tags-2026-10-09"`

  - `"efs-2026-10-01"`

  - `"google-managed-data-controls-2026-09-01"`

  - `"mcp-client-2026-11-21"`

  - `"platform-efs-attestation-2026-11-05"`

  - `"resumption-2026-10-08"`

  - `"thinking-display-titles-2026-12-01"`

  - `"user-profiles-billing-2026-10-01"`

### Returns

- `BetaClaudeCodeRBACGroupManagedSettings object`

  - `type: "claude_code_rbac_group_managed_settings"`

    Always `claude_code_rbac_group_managed_settings`.

    default: claude_code_rbac_group_managed_settings

  - `created_at: string`

    When the settings document this group uses was first stored, in RFC 3339 format. This can be earlier than when the group got its settings, and it changes if the group gets a different document.

    format: date-time

  - `rbac_group_id: string`

    The RBAC Group's ID, prefixed `rbac_group_`.

  - `rbac_group_status: BetaClaudeCodeRBACGroupStatus`

    Whether the group is still one of the organization's RBAC Groups. Its `type` is `active` if it is, `deleted` if it is not, and `unknown` if that cannot be checked right now. A deleted group's settings stay in `rbac_group_order` but match no member.

    - `BetaClaudeCodeRBACGroupStatusActive object`

      - `type: "active"`

        Always `active`.

        default: active

    - `BetaClaudeCodeRBACGroupStatusDeleted object`

      - `type: "deleted"`

        Always `deleted`.

        default: deleted

    - `BetaClaudeCodeRBACGroupStatusUnknown object`

      - `type: "unknown"`

        Always `unknown`.

        default: unknown

  - `settings: map[unknown] or null`

    The group's settings document, or `null` if it can no longer be read. Replacing the document makes the settings readable again.

  - `updated_at: string`

    When this group's settings or its position in the order last changed, in RFC 3339 format. Its position changes whenever the number of groups ahead of it changes.

    format: date-time

### Errors

Any method can also return the general [HTTP errors](https://platform.claude.com/docs/en/api/errors?sdk=http).

Each code below is the value of `error.details.error_code` in the response body.

- `cmek_feature_unsupported` (HTTP status 400)

  This stored settings document currently cannot be read or replaced. Contact support. If you no longer need these settings, you can instead delete the group's settings or clear the default settings.

- `cmek_key_disabled` (HTTP status 400)

  The workspace's customer-managed encryption key is disabled or revoked. Re-enable the key, then retry.

- `rbac_group_managed_settings_not_found` (HTTP status 404)

  This RBAC Group has no Claude Code managed settings.
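
A `404` alone does not show that a group has no settings, because a request without the beta header also returns `404`. A minimal sketch of branching on `error.details.error_code` and on a `null` `settings` value, assuming `curl` and `jq` are installed; the function name `get_group_settings` and its exit codes are hypothetical.

```bash
# Hypothetical helper; assumes curl and jq are installed.
# Exit codes (illustrative): 0 ok, 1 other error, 2 no settings, 3 unreadable settings.
get_group_settings() {
  local group_id="$1" resp code body error_code

  # -w appends the HTTP status code as the last line of output.
  resp=$(curl -sS -w '\n%{http_code}' \
    "https://api.anthropic.com/v1/organizations/claude_code/managed_settings/rbac_groups/$group_id" \
    -H 'anthropic-version: 2026-10-21' \
    -H 'anthropic-beta: ce-claude-code-managed-settings-2026-10-06' \
    -H "Authorization: Bearer $ANTHROPIC_API_KEY") || return 1
  code=$(printf '%s\n' "$resp" | tail -n 1)
  body=$(printf '%s\n' "$resp" | sed '$d')

  if [ "$code" = 200 ]; then
    # A null settings value means the stored document can no longer be read.
    if [ "$(printf '%s' "$body" | jq -r '.settings | type')" = null ]; then
      echo "settings are unreadable; replace the document" >&2
      return 3
    fi
    printf '%s' "$body" | jq -c '.settings'
    return 0
  fi

  error_code=$(printf '%s' "$body" | jq -r '.error.details.error_code // empty')
  if [ "$error_code" = rbac_group_managed_settings_not_found ]; then
    echo "group has no settings" >&2
    return 2
  fi
  printf 'HTTP %s: %s\n' "$code" "$body" >&2
  return 1
}
```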

### Example

```bash
curl https://api.anthropic.com/v1/organizations/claude_code/managed_settings/rbac_groups/$RBAC_GROUP_ID \
    -H 'anthropic-version: 2026-10-21' \
    -H 'anthropic-beta: ce-claude-code-managed-settings-2026-10-06' \
    -H "Authorization: Bearer $ANTHROPIC_API_KEY"
```

#### Response (200)

```json
{
  "created_at": "2019-12-27T18:11:19.117Z",
  "rbac_group_id": "rbac_group_012rppKaSVsmTo6NqRDXQXNF",
  "rbac_group_status": {
    "type": "active"
  },
  "settings": {
    "foo": "bar"
  },
  "type": "claude_code_rbac_group_managed_settings",
  "updated_at": "2019-12-27T18:11:19.117Z"
}
```

## Set RBAC Group Claude Code Managed Settings

**POST** `/v1/organizations/claude_code/managed_settings/rbac_groups/{rbac_group_id}`

Create or replace an RBAC Group's Claude Code managed settings.

New settings join the end of `rbac_group_order`, and existing settings keep their place. Until the group is moved up, its members who also belong to an earlier group keep the earlier group's settings.

In `organization` mode, a write changes no member's settings until the organization switches to `rbac_groups` mode. Once a group has settings, that switch no longer copies the organization settings into the default settings. Members who belong to no RBAC Group in `rbac_group_order` then receive no settings unless you set the default settings before the switch.
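
These precedence rules can be sketched as a first-match lookup. This is a simplified model, assuming `rbac_groups` mode and that the earliest matching group wins outright; the function name and group IDs are hypothetical.

```bash
# Hypothetical model of precedence in rbac_groups mode.
# Assumption: the earliest group in the order that the member belongs to wins.
# Arguments: order (space-separated), member's groups (space-separated), yes|no for a default.
effective_settings_source() {
  local order="$1" member_groups="$2" has_default="$3" group

  for group in $order; do
    # Surrounding spaces make this a whole-ID match.
    case " $member_groups " in
      *" $group "*) echo "$group"; return 0 ;;
    esac
  done

  # No group matched: fall back to the default settings, if any exist.
  if [ "$has_default" = yes ]; then echo default; else echo none; fi
}

# A newly written group joins the end, so the earlier group still wins.
effective_settings_source "rbac_group_a rbac_group_new" "rbac_group_new rbac_group_a" no # → rbac_group_a
# A member in no listed group gets nothing when no default is set.
effective_settings_source "rbac_group_a rbac_group_new" "rbac_group_other" no # → none
```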

Get the group's ID from the RBAC Groups API. A single key can hold both the `read:rbac_groups` and `write:claude_code_managed_settings` scopes.

**Accepted credentials:** an organization-level Admin API key with the `write:claude_code_managed_settings` scope.

Every request must include the beta header `anthropic-beta: ce-claude-code-managed-settings-2026-10-06`. A request without it, or from an organization not enabled for this beta, returns `404`. The Claude Code Managed Settings API is in beta and is available to Claude Enterprise organizations only.

A write that returns `503` may still have been applied. Retrying it is safe.
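
A minimal sketch of retrying only on `503`, assuming `curl` is installed and a local file holds the full request body (`{"settings": {...}}`). The function name `set_group_settings`, the four attempts, and the delays are illustrative choices, not part of the API.

```bash
# Hypothetical helper; assumes the file holds the full JSON request body.
set_group_settings() {
  local group_id="$1" body_file="$2" attempt code

  for attempt in 1 2 3 4; do # assumption: illustrative attempt count
    # --data-binary makes this a POST and sends the file unchanged.
    code=$(curl -sS -o /dev/null -w '%{http_code}' \
      "https://api.anthropic.com/v1/organizations/claude_code/managed_settings/rbac_groups/$group_id" \
      -H 'Content-Type: application/json' \
      -H 'anthropic-version: 2026-10-21' \
      -H 'anthropic-beta: ce-claude-code-managed-settings-2026-10-06' \
      -H "Authorization: Bearer $ANTHROPIC_API_KEY" \
      --data-binary "@$body_file") || return 1

    case "$code" in
      200) return 0 ;;
      503)
        # Wait longer after each failure; skip the wait after the last attempt.
        if [ "$attempt" -lt 4 ]; then sleep $((attempt * 2)); fi
        ;;
      *) echo "HTTP $code; not retrying" >&2; return 1 ;;
    esac
  done

  echo "still 503; the write may or may not have been applied" >&2
  return 1
}
```

Each attempt sends the same whole document, so a repeated write leaves the group with the same settings.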

### Path parameters

- `rbac_group_id: string`

  The RBAC Group's ID, prefixed `rbac_group_`.

### Headers

- `"anthropic-version": optional string`

  The version of the Claude API you want to use.

  Read more about [versioning and our version history](https://platform.claude.com/docs/en/api/versioning?sdk=http).

- `"anthropic-beta": array of AnthropicBeta`

  This endpoint is in beta: requests must send `ce-claude-code-managed-settings-2026-10-06` in this header.

  - `string`

  - `"computer-use-2024-10-22"`

  - `"computer-use-2025-01-24"`

  - `"output-128k-2025-02-19"`

  - `"mcp-client-2025-04-04"`

  - `"mcp-client-2025-11-20"`

  - `"dev-full-thinking-2025-05-14"`

  - `"interleaved-thinking-2025-05-14"`

  - `"code-execution-2025-05-22"`

  - `"context-1m-2025-08-07"`

  - `"context-management-2025-06-27"`

  - `"model-context-window-exceeded-2025-08-26"`

  - `"fast-mode-2026-02-01"`

  - `"output-300k-2026-03-24"`

  - `"user-profiles-2026-03-24"`

  - `"user-profiles-2026-08-18"`

  - `"user-profiles-2026-09-04"`

  - `"advisor-tool-2026-03-01"`

  - `"managed-agents-2026-04-01"`

  - `"dreaming-2026-04-21"`

  - `"thinking-token-count-2026-05-13"`

  - `"server-side-fallback-2026-06-01"`

  - `"server-side-fallback-2026-07-01"`

  - `"fallback-credit-2026-06-01"`

  - `"fallback-credit-2026-07-01"`

  - `"agent-memory-2026-07-22"`

  - `"mid-conversation-tool-changes-2026-07-01"`

  - `"compact-2026-01-12"`

  - `"computer-use-2025-11-24"`

  - `"mcp-tunnels-2026-06-22"`

  - `"structured-outputs-2025-11-13"`

  - `"task-budgets-2026-03-13"`

  - `"thinking-display-updates-2026-08-18"`

  - `"mid-conversation-output-config-2026-07-01"`

  - `"thinking-binding-controls-2026-08-01"`

  - `"mid-conversation-system-clear-at-2026-08-21"`

  - `"compact-2026-09-04"`

  - `"inline-tools-2026-09-15"`

  - `"mcp-client-2026-09-15"`

  - `"ce-plugins-2026-09-01"`

  - `"spend-limit-reads-2026-09-26"`

  - `"telemetry-destinations-2026-08-11"`

  - `"webhooks-2026-10-07"`

  - `"admin-user-sign-out-2026-10-08"`

  - `"message-threads-2026-08-12"`

  - `"analytics-usage-cost-2026-08-24"`

  - `"experimental-claude-tag-2026-10-21"`

  - `"admin-ip-allowlist-2026-10-22"`

  - `"ce-claude-code-managed-settings-2026-10-06"`

  - `"ce-connectors-2026-09-16"`

  - `"ce-project-tags-2026-10-09"`

  - `"efs-2026-10-01"`

  - `"google-managed-data-controls-2026-09-01"`

  - `"mcp-client-2026-11-21"`

  - `"platform-efs-attestation-2026-11-05"`

  - `"resumption-2026-10-08"`

  - `"thinking-display-titles-2026-12-01"`

  - `"user-profiles-billing-2026-10-01"`

### Body parameters

- `settings: map[unknown]`

  The whole settings document, a JSON object of Claude Code managed settings. It replaces any stored document. The document can be at most 1 MiB, measured as compact JSON with non-ASCII characters written as Unicode escapes.
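
You can estimate this size locally before sending. A minimal sketch, assuming `jq` is installed, the file holds only the settings object, and `jq`'s compact ASCII output is close to the server's measurement; the function name `check_settings_size` is hypothetical.

```bash
# Hypothetical helper; assumes jq's serialization approximates the server's.
# Prints the measured size in bytes and fails if it exceeds 1 MiB.
check_settings_size() {
  local file="$1" limit=1048576 size # 1 MiB = 1024 * 1024 bytes

  # The document must be a JSON object.
  jq -e 'type == "object"' "$file" >/dev/null || return 2

  # -c: compact, -a: escape non-ASCII as \uXXXX, -j: no trailing newline.
  size=$(( $(jq -c -a -j . "$file" | wc -c) ))
  echo "$size"
  [ "$size" -le "$limit" ]
}
```

Escaping matters for the count: `é` takes two bytes in UTF-8 but six as `\u00e9`.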

### Returns

- `BetaClaudeCodeRBACGroupManagedSettings object`

  - `type: "claude_code_rbac_group_managed_settings"`

    Always `claude_code_rbac_group_managed_settings`.

    default: claude_code_rbac_group_managed_settings

  - `created_at: string`

    When the settings document this group uses was first stored, in RFC 3339 format. This can be earlier than when the group got its settings, and it changes if the group gets a different document.

    format: date-time

  - `rbac_group_id: string`

    The RBAC Group's ID, prefixed `rbac_group_`.

  - `rbac_group_status: BetaClaudeCodeRBACGroupStatus`

    Whether the group is still one of the organization's RBAC Groups. Its `type` is `active` if it is, `deleted` if it is not, and `unknown` if that cannot be checked right now. A deleted group's settings stay in `rbac_group_order` but match no member.

    - `BetaClaudeCodeRBACGroupStatusActive object`

      - `type: "active"`

        Always `active`.

        default: active

    - `BetaClaudeCodeRBACGroupStatusDeleted object`

      - `type: "deleted"`

        Always `deleted`.

        default: deleted

    - `BetaClaudeCodeRBACGroupStatusUnknown object`

      - `type: "unknown"`

        Always `unknown`.

        default: unknown

  - `settings: map[unknown] or null`

    The group's settings document, or `null` if it can no longer be read. Replacing the document makes the settings readable again.

  - `updated_at: string`

    When this group's settings or its position in the order last changed, in RFC 3339 format. Its position changes whenever the number of groups ahead of it changes.

    format: date-time

### Errors

Any method can also return the general [HTTP errors](https://platform.claude.com/docs/en/api/errors?sdk=http).

Each code below is the value of `error.details.error_code` in the response body.

- `cmek_feature_unsupported` (HTTP status 400)

  This stored settings document currently cannot be read or replaced. Contact support. If you no longer need these settings, you can instead delete the group's settings or clear the default settings.

- `cmek_key_disabled` (HTTP status 400)

  The workspace's customer-managed encryption key is disabled or revoked. Re-enable the key, then retry.

- `rbac_group_order_limit_exceeded` (HTTP status 400)

  The RBAC Group order already has the maximum number of groups. Delete another group's settings first.

- `request_body_timeout` (HTTP status 400)

  The request body did not finish arriving in time, so nothing was done. Send a smaller body, or send it over a faster connection.

- `settings_document_limit_exceeded` (HTTP status 400)

  The organization has reached its limit of settings documents, counting unused ones. An owner can remove unused documents in claude.ai. Deleting a group's settings or clearing the default settings also frees a document, if nothing else uses it. None of these works once the organization has also reached its settings history limit.

- `settings_history_limit_exceeded` (HTTP status 400)

  The organization has reached its settings history limit, a cap on stored versions of its settings documents. Nothing in the API or claude.ai lowers the count, so contact support. Creating or deleting group settings, creating or clearing the default settings, and reordering are refused. Changing the mode still works, unless it would copy the organization settings into a new default.

- `sandbox_egress_restricted` (HTTP status 403)

  The request came from a Claude sandbox with restricted network access, which is not allowed to make this request. Send it from outside the sandbox, or from a sandbox with unrestricted network access.

- `rbac_group_not_found` (HTTP status 404)

  The RBAC Group is not one of the organization's groups.

### Example

```bash
curl https://api.anthropic.com/v1/organizations/claude_code/managed_settings/rbac_groups/$RBAC_GROUP_ID \
    -H 'Content-Type: application/json' \
    -H 'anthropic-version: 2026-10-21' \
    -H 'anthropic-beta: ce-claude-code-managed-settings-2026-10-06' \
    -H "Authorization: Bearer $ANTHROPIC_API_KEY" \
    -d '{
          "settings": {
            "permissions": {
              "deny": [
                "Read(./.env)"
              ]
            }
          }
        }'
```

#### Response (200)

```json
{
  "created_at": "2019-12-27T18:11:19.117Z",
  "rbac_group_id": "rbac_group_012rppKaSVsmTo6NqRDXQXNF",
  "rbac_group_status": {
    "type": "active"
  },
  "settings": {
    "foo": "bar"
  },
  "type": "claude_code_rbac_group_managed_settings",
  "updated_at": "2019-12-27T18:11:19.117Z"
}
```

## Delete RBAC Group Claude Code Managed Settings

**DELETE** `/v1/organizations/claude_code/managed_settings/rbac_groups/{rbac_group_id}`

Delete an RBAC Group's Claude Code managed settings and remove the group from `rbac_group_order`.

Deleting the settings of a group that has none returns `404` with the error code `rbac_group_managed_settings_not_found`. If you get that code when retrying a delete that returned `503`, the settings are gone.

**Accepted credentials:** an organization-level Admin API key with the `write:claude_code_managed_settings` scope.

Every request must include the beta header `anthropic-beta: ce-claude-code-managed-settings-2026-10-06`. A request without it, or from an organization not enabled for this beta, returns `404`. The Claude Code Managed Settings API is in beta and is available to Claude Enterprise organizations only.

A write that returns `503` may still have been applied. Retrying it is safe.
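
A minimal sketch of a retrying delete that counts `rbac_group_managed_settings_not_found` as success only after an earlier `503`. It assumes `curl` is installed; the function name `delete_group_settings`, the four attempts, the delays, and the plain text match on the error code are illustrative choices.

```bash
# Hypothetical helper; attempt count and delays are illustrative.
delete_group_settings() {
  local group_id="$1" saw_503=no attempt resp code

  for attempt in 1 2 3 4; do
    # -w appends the HTTP status code as the last line of output.
    resp=$(curl -sS -X DELETE -w '\n%{http_code}' \
      "https://api.anthropic.com/v1/organizations/claude_code/managed_settings/rbac_groups/$group_id" \
      -H 'anthropic-version: 2026-10-21' \
      -H 'anthropic-beta: ce-claude-code-managed-settings-2026-10-06' \
      -H "Authorization: Bearer $ANTHROPIC_API_KEY") || return 1
    code=$(printf '%s\n' "$resp" | tail -n 1)

    case "$code" in
      200) return 0 ;;
      503)
        saw_503=yes
        if [ "$attempt" -lt 4 ]; then sleep $((attempt * 2)); fi
        ;;
      404)
        # After a 503, this error code means the settings are gone.
        # Assumption: a text match on the quoted code is enough here.
        if [ "$saw_503" = yes ]; then
          case "$resp" in
            *'"rbac_group_managed_settings_not_found"'*) return 0 ;;
          esac
        fi
        printf '%s\n' "$resp" >&2
        return 1
        ;;
      *) printf '%s\n' "$resp" >&2; return 1 ;;
    esac
  done

  echo "still 503; the delete may or may not have been applied" >&2
  return 1
}
```

A `404` on the first attempt still fails, so a mistyped group ID is not reported as a successful delete.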

### Path parameters

- `rbac_group_id: string`

  The RBAC Group's ID, prefixed `rbac_group_`.

### Headers

- `"anthropic-version": optional string`

  The version of the Claude API you want to use.

  Read more about [versioning and our version history](https://platform.claude.com/docs/en/api/versioning?sdk=http).

- `"anthropic-beta": array of AnthropicBeta`

  This endpoint is in beta: requests must send `ce-claude-code-managed-settings-2026-10-06` in this header.

  - `string`

  - `"computer-use-2024-10-22"`

  - `"computer-use-2025-01-24"`

  - `"output-128k-2025-02-19"`

  - `"mcp-client-2025-04-04"`

  - `"mcp-client-2025-11-20"`

  - `"dev-full-thinking-2025-05-14"`

  - `"interleaved-thinking-2025-05-14"`

  - `"code-execution-2025-05-22"`

  - `"context-1m-2025-08-07"`

  - `"context-management-2025-06-27"`

  - `"model-context-window-exceeded-2025-08-26"`

  - `"fast-mode-2026-02-01"`

  - `"output-300k-2026-03-24"`

  - `"user-profiles-2026-03-24"`

  - `"user-profiles-2026-08-18"`

  - `"user-profiles-2026-09-04"`

  - `"advisor-tool-2026-03-01"`

  - `"managed-agents-2026-04-01"`

  - `"dreaming-2026-04-21"`

  - `"thinking-token-count-2026-05-13"`

  - `"server-side-fallback-2026-06-01"`

  - `"server-side-fallback-2026-07-01"`

  - `"fallback-credit-2026-06-01"`

  - `"fallback-credit-2026-07-01"`

  - `"agent-memory-2026-07-22"`

  - `"mid-conversation-tool-changes-2026-07-01"`

  - `"compact-2026-01-12"`

  - `"computer-use-2025-11-24"`

  - `"mcp-tunnels-2026-06-22"`

  - `"structured-outputs-2025-11-13"`

  - `"task-budgets-2026-03-13"`

  - `"thinking-display-updates-2026-08-18"`

  - `"mid-conversation-output-config-2026-07-01"`

  - `"thinking-binding-controls-2026-08-01"`

  - `"mid-conversation-system-clear-at-2026-08-21"`

  - `"compact-2026-09-04"`

  - `"inline-tools-2026-09-15"`

  - `"mcp-client-2026-09-15"`

  - `"ce-plugins-2026-09-01"`

  - `"spend-limit-reads-2026-09-26"`

  - `"telemetry-destinations-2026-08-11"`

  - `"webhooks-2026-10-07"`

  - `"admin-user-sign-out-2026-10-08"`

  - `"message-threads-2026-08-12"`

  - `"analytics-usage-cost-2026-08-24"`

  - `"experimental-claude-tag-2026-10-21"`

  - `"admin-ip-allowlist-2026-10-22"`

  - `"ce-claude-code-managed-settings-2026-10-06"`

  - `"ce-connectors-2026-09-16"`

  - `"ce-project-tags-2026-10-09"`

  - `"efs-2026-10-01"`

  - `"google-managed-data-controls-2026-09-01"`

  - `"mcp-client-2026-11-21"`

  - `"platform-efs-attestation-2026-11-05"`

  - `"resumption-2026-10-08"`

  - `"thinking-display-titles-2026-12-01"`

  - `"user-profiles-billing-2026-10-01"`

### Returns

- `BetaDeletedClaudeCodeRBACGroupManagedSettings object`

  - `type: "claude_code_rbac_group_managed_settings_deleted"`

    Always `claude_code_rbac_group_managed_settings_deleted`.

    default: claude_code_rbac_group_managed_settings_deleted

  - `rbac_group_id: string`

    The RBAC Group's ID, prefixed `rbac_group_`.

### Errors

Any method can also return the general [HTTP errors](https://platform.claude.com/docs/en/api/errors?sdk=http).

Each code below is the value of `error.details.error_code` in the response body.

- `cmek_key_disabled` (HTTP status 400)

  The workspace's customer-managed encryption key is disabled or revoked. Re-enable the key, then retry.

- `settings_history_limit_exceeded` (HTTP status 400)

  The organization has reached its settings history limit, a cap on stored versions of its settings documents. Nothing in the API or claude.ai lowers the count, so contact support. Creating or deleting group settings, creating or clearing the default settings, and reordering are refused. Changing the mode still works, unless it would copy the organization settings into a new default.

- `sandbox_egress_restricted` (HTTP status 403)

  The request came from a Claude sandbox with restricted network access, which is not allowed to make this request. Send it from outside the sandbox, or from a sandbox with unrestricted network access.

- `rbac_group_managed_settings_not_found` (HTTP status 404)

  This RBAC Group has no Claude Code managed settings.

### Example

```bash
curl https://api.anthropic.com/v1/organizations/claude_code/managed_settings/rbac_groups/$RBAC_GROUP_ID \
    -X DELETE \
    -H 'anthropic-version: 2026-10-21' \
    -H 'anthropic-beta: ce-claude-code-managed-settings-2026-10-06' \
    -H "Authorization: Bearer $ANTHROPIC_API_KEY"
```

#### Response (200)

```json
{
  "rbac_group_id": "rbac_group_012rppKaSVsmTo6NqRDXQXNF",
  "type": "claude_code_rbac_group_managed_settings_deleted"
}
```

## Domain types

### Beta Claude Code RBAC Group Managed Settings

- `BetaClaudeCodeRBACGroupManagedSettings object`

  - `type: "claude_code_rbac_group_managed_settings"`

    Always `claude_code_rbac_group_managed_settings`.

    default: claude_code_rbac_group_managed_settings

  - `created_at: string`

    When the settings document this group uses was first stored, in RFC 3339 format. This can be earlier than when the group got its settings, and it changes if the group gets a different document.

    format: date-time

  - `rbac_group_id: string`

    The RBAC Group's ID, prefixed `rbac_group_`.

  - `rbac_group_status: BetaClaudeCodeRBACGroupStatus`

    Whether the group is still one of the organization's RBAC Groups. Its `type` is `active` if it is, `deleted` if it is not, and `unknown` if that cannot be checked right now. A deleted group's settings stay in `rbac_group_order` but match no member.

    - `BetaClaudeCodeRBACGroupStatusActive object`

      - `type: "active"`

        Always `active`.

        default: active

    - `BetaClaudeCodeRBACGroupStatusDeleted object`

      - `type: "deleted"`

        Always `deleted`.

        default: deleted

    - `BetaClaudeCodeRBACGroupStatusUnknown object`

      - `type: "unknown"`

        Always `unknown`.

        default: unknown

  - `settings: map[unknown] or null`

    The group's settings document, or `null` if it can no longer be read. Replacing the document makes the settings readable again.

  - `updated_at: string`

    When this group's settings or its position in the order last changed, in RFC 3339 format. Its position changes whenever the number of groups ahead of it changes.

    format: date-time

### Beta Claude Code RBAC Group Managed Settings Summary

- `BetaClaudeCodeRBACGroupManagedSettingsSummary object`

  - `type: "claude_code_rbac_group_managed_settings_summary"`

    Always `claude_code_rbac_group_managed_settings_summary`.

    default: claude_code_rbac_group_managed_settings_summary

  - `created_at: string`

    When the settings document this group uses was first stored, in RFC 3339 format. This can be earlier than when the group got its settings, and it changes if the group gets a different document.

    format: date-time

  - `rbac_group_id: string`

    The RBAC Group's ID, prefixed `rbac_group_`.

  - `rbac_group_status: BetaClaudeCodeRBACGroupStatus`

    Whether the group is still one of the organization's RBAC Groups. Its `type` is `active` if it is, `deleted` if it is not, and `unknown` if that cannot be checked right now. A deleted group's settings stay in `rbac_group_order` but match no member.

    - `BetaClaudeCodeRBACGroupStatusActive object`

      - `type: "active"`

        Always `active`.

        default: active

    - `BetaClaudeCodeRBACGroupStatusDeleted object`

      - `type: "deleted"`

        Always `deleted`.

        default: deleted

    - `BetaClaudeCodeRBACGroupStatusUnknown object`

      - `type: "unknown"`

        Always `unknown`.

        default: unknown

  - `updated_at: string`

    When this group's settings or its position in the order last changed, in RFC 3339 format. Its position changes whenever the number of groups ahead of it changes.

    format: date-time

### Beta Claude Code RBAC Group Status

- `BetaClaudeCodeRBACGroupStatus = BetaClaudeCodeRBACGroupStatusActive or BetaClaudeCodeRBACGroupStatusDeleted or BetaClaudeCodeRBACGroupStatusUnknown`

  - `BetaClaudeCodeRBACGroupStatusActive object`

    - `type: "active"`

      Always `active`.

      default: active

  - `BetaClaudeCodeRBACGroupStatusDeleted object`

    - `type: "deleted"`

      Always `deleted`.

      default: deleted

  - `BetaClaudeCodeRBACGroupStatusUnknown object`

    - `type: "unknown"`

      Always `unknown`.

      default: unknown

### Beta Claude Code RBAC Group Status Active

- `BetaClaudeCodeRBACGroupStatusActive object`

  - `type: "active"`

    Always `active`.

    default: active

### Beta Claude Code RBAC Group Status Deleted

- `BetaClaudeCodeRBACGroupStatusDeleted object`

  - `type: "deleted"`

    Always `deleted`.

    default: deleted

### Beta Claude Code RBAC Group Status Unknown

- `BetaClaudeCodeRBACGroupStatusUnknown object`

  - `type: "unknown"`

    Always `unknown`.

    default: unknown

### Beta Deleted Claude Code RBAC Group Managed Settings

- `BetaDeletedClaudeCodeRBACGroupManagedSettings object`

  - `type: "claude_code_rbac_group_managed_settings_deleted"`

    Always `claude_code_rbac_group_managed_settings_deleted`.

    default: claude_code_rbac_group_managed_settings_deleted

  - `rbac_group_id: string`

    The RBAC Group's ID, prefixed `rbac_group_`.