---
title: RBAC Roles
url: https://platform.claude.com/docs/en/api/beta/organization/rbac_roles
---

# RBAC Roles

## List RBAC Roles

**GET** `/v1/organizations/rbac_roles`

List RBAC Roles in the organization.

The RBAC Roles API is available to Claude Enterprise organizations only.

### Query parameters

- `limit: optional number`

  Number of items to return per page.

  Defaults to `20`. Ranges from `1` to `1000`.

  default: 20, minimum: 1, maximum: 1000

- `page: optional string`

  To fetch the next page, set this to the `next_page` token from the previous response.

### Headers

- `"anthropic-version": optional string`

  The version of the Claude API you want to use.

  Read more about [versioning and our version history](https://platform.claude.com/docs/en/api/versioning?sdk=http).

### Returns

- `data: array of BetaRBACRole`

  - `type: "rbac_role"`

    Object type.

    For RBAC Roles, this is always `"rbac_role"`.

    default: rbac_role

  - `id: string`

    ID of the RBAC Role.

  - `created_at: string`

    RFC 3339 datetime string indicating when the RBAC Role was created.

    format: date-time

  - `display_name: string`

    Name of the RBAC Role. For a built-in role, this is Anthropic's name for the access that the role grants. Anthropic may change this name, so store the role's `id` if you need a lasting reference.

  - `source: BetaRBACRoleSource`

    Whether the RBAC Role is built-in or custom. More values of `type` may be added, so do not treat every role that is not `built_in` as `custom`.

    - `BetaRBACRoleSourceBuiltIn object`

      - `type: "built_in"`

        Anthropic provisions the RBAC Role, and the organization's administrators cannot change or delete it.

        default: built_in

    - `BetaRBACRoleSourceCustom object`

      - `type: "custom"`

        The organization's administrators can change and delete the RBAC Role.

        default: custom

  - `updated_at: string`

    RFC 3339 datetime string indicating when the RBAC Role was last updated.

    format: date-time

- `has_more: boolean`

  Indicates whether there are more results beyond this page.

- `next_page: string or null`

  Opaque cursor for the next page. Pass it as the `page` parameter on the next
  request.

### Errors

Each code below is the value of `error.details.error_code` in the response body.

In addition to these codes, any method can return the general [HTTP errors](https://platform.claude.com/docs/en/api/errors?sdk=http).

- `organization_type_not_supported` (HTTP status 400)

  The endpoint does not support the organization's type. Each endpoint's description says which organization types it supports.

- `parent_organization_required` (HTTP status 400)

  The endpoint serves only organizations that belong to a parent organization, and this organization belongs to none.

### Example

```bash
curl https://api.anthropic.com/v1/organizations/rbac_roles \
    -H 'anthropic-version: 2026-10-21' \
    -H "Authorization: Bearer $ANTHROPIC_API_KEY"
```

#### Response (200)

```json
{
  "data": [
    {
      "id": "rbac_role_016J8xVtKpDq3Wy9ZmN2hR4s",
      "created_at": "2024-10-30T23:58:27.427722Z",
      "display_name": "Project Editor",
      "source": {
        "type": "built_in"
      },
      "type": "rbac_role",
      "updated_at": "2024-10-30T23:58:27.427722Z"
    }
  ],
  "has_more": true,
  "next_page": "eyJjdXJzb3IiOiAicmJhY19yb2xlXzAxIn0"
}
```
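
A response with `has_more` set to `true` holds only part of the list, so a client that needs every role has to follow the cursor. The following is a minimal sketch of that loop, assuming `jq` is installed; the function name `list_all_role_ids` is hypothetical.

```bash
# Hypothetical helper: print the ID of every RBAC Role, one per line.
# Assumes jq is installed and ANTHROPIC_API_KEY is set.
list_all_role_ids() {
  local page="" body
  while :; do
    # -G sends the data as query parameters; "page" is added only once a cursor exists.
    body=$(curl -sS --fail -G https://api.anthropic.com/v1/organizations/rbac_roles \
        -H 'anthropic-version: 2026-10-21' \
        -H "Authorization: Bearer $ANTHROPIC_API_KEY" \
        --data-urlencode "limit=1000" \
        ${page:+--data-urlencode "page=$page"}) || return 1

    printf '%s\n' "$body" | jq -r '.data[].id'

    # Keep the cursor only when more results remain; otherwise stop.
    page=$(printf '%s\n' "$body" | jq -r 'if .has_more then (.next_page // empty) else empty end')
    [ -n "$page" ] || break
  done
}
```

The cursor is opaque, so the sketch passes it back unchanged and lets `--data-urlencode` handle escaping. Requesting the maximum `limit` keeps the number of round trips low.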

## Get RBAC Role

**GET** `/v1/organizations/rbac_roles/{rbac_role_id}`

Retrieve an RBAC Role by ID.

The RBAC Roles API is available to Claude Enterprise organizations only.

### Path parameters

- `rbac_role_id: string`

  ID of the RBAC Role.

### Headers

- `"anthropic-version": optional string`

  The version of the Claude API you want to use.

  Read more about [versioning and our version history](https://platform.claude.com/docs/en/api/versioning?sdk=http).

### Returns

- `BetaRBACRole object`

  - `type: "rbac_role"`

    Object type.

    For RBAC Roles, this is always `"rbac_role"`.

    default: rbac_role

  - `id: string`

    ID of the RBAC Role.

  - `created_at: string`

    RFC 3339 datetime string indicating when the RBAC Role was created.

    format: date-time

  - `display_name: string`

    Name of the RBAC Role. For a built-in role, this is Anthropic's name for the access that the role grants. Anthropic may change this name, so store the role's `id` if you need a lasting reference.

  - `source: BetaRBACRoleSource`

    Whether the RBAC Role is built-in or custom. More values of `type` may be added, so do not treat every role that is not `built_in` as `custom`.

    - `BetaRBACRoleSourceBuiltIn object`

      - `type: "built_in"`

        Anthropic provisions the RBAC Role, and the organization's administrators cannot change or delete it.

        default: built_in

    - `BetaRBACRoleSourceCustom object`

      - `type: "custom"`

        The organization's administrators can change and delete the RBAC Role.

        default: custom

  - `updated_at: string`

    RFC 3339 datetime string indicating when the RBAC Role was last updated.

    format: date-time

### Errors

Each code below is the value of `error.details.error_code` in the response body.

In addition to these codes, any method can return the general [HTTP errors](https://platform.claude.com/docs/en/api/errors?sdk=http).

- `organization_type_not_supported` (HTTP status 400)

  The endpoint does not support the organization's type. Each endpoint's description says which organization types it supports.

- `parent_organization_required` (HTTP status 400)

  The endpoint serves only organizations that belong to a parent organization, and this organization belongs to none.

- `rbac_role_not_found` (HTTP status 404)

  No RBAC Role with this ID was found.
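
Two of these codes share HTTP status 400, so a client has to read `error.details.error_code` to tell them apart. One way to do that is sketched here, assuming `jq` is installed; the function names and message strings are hypothetical.

```bash
# Hypothetical helper: map an error_code value to a short message.
explain_rbac_error() {
  case "$1" in
    organization_type_not_supported) echo "unsupported organization type" ;;
    parent_organization_required)    echo "organization has no parent organization" ;;
    rbac_role_not_found)             echo "no role with this ID" ;;
    *)                               echo "general HTTP error" ;;
  esac
}

# Hypothetical helper: print the role JSON on success, or a message on stderr.
# Assumes jq is installed and ANTHROPIC_API_KEY is set.
get_role() {
  local response http_status body code
  # -w appends the HTTP status code on its own final line.
  response=$(curl -sS -w '\n%{http_code}' \
      "https://api.anthropic.com/v1/organizations/rbac_roles/$1" \
      -H 'anthropic-version: 2026-10-21' \
      -H "Authorization: Bearer $ANTHROPIC_API_KEY") || return 1
  http_status=$(printf '%s\n' "$response" | tail -n 1)
  body=$(printf '%s\n' "$response" | sed '$d')

  if [ "$http_status" = "200" ]; then
    printf '%s\n' "$body"
    return 0
  fi

  # Fall back to an empty code when the body is not JSON or has no error_code.
  code=$(printf '%s\n' "$body" | jq -r '.error.details.error_code // empty' 2>/dev/null) || code=""
  echo "HTTP $http_status: $(explain_rbac_error "$code")" >&2
  return 1
}
```

The sketch omits curl's `--fail` flag on purpose, because that flag discards the error body that carries the code.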

### Example

```bash
curl "https://api.anthropic.com/v1/organizations/rbac_roles/$RBAC_ROLE_ID" \
    -H 'anthropic-version: 2026-10-21' \
    -H "Authorization: Bearer $ANTHROPIC_API_KEY"
```

#### Response (200)

```json
{
  "id": "rbac_role_016J8xVtKpDq3Wy9ZmN2hR4s",
  "created_at": "2024-10-30T23:58:27.427722Z",
  "display_name": "Project Editor",
  "source": {
    "type": "built_in"
  },
  "type": "rbac_role",
  "updated_at": "2024-10-30T23:58:27.427722Z"
}
```

## Domain types

### Beta RBAC Role

- `BetaRBACRole object`

  - `type: "rbac_role"`

    Object type.

    For RBAC Roles, this is always `"rbac_role"`.

    default: rbac_role

  - `id: string`

    ID of the RBAC Role.

  - `created_at: string`

    RFC 3339 datetime string indicating when the RBAC Role was created.

    format: date-time

  - `display_name: string`

    Name of the RBAC Role. For a built-in role, this is Anthropic's name for the access that the role grants. Anthropic may change this name, so store the role's `id` if you need a lasting reference.

  - `source: BetaRBACRoleSource`

    Whether the RBAC Role is built-in or custom. More values of `type` may be added, so do not treat every role that is not `built_in` as `custom`.

    - `BetaRBACRoleSourceBuiltIn object`

      - `type: "built_in"`

        Anthropic provisions the RBAC Role, and the organization's administrators cannot change or delete it.

        default: built_in

    - `BetaRBACRoleSourceCustom object`

      - `type: "custom"`

        The organization's administrators can change and delete the RBAC Role.

        default: custom

  - `updated_at: string`

    RFC 3339 datetime string indicating when the RBAC Role was last updated.

    format: date-time
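
Because `display_name` can change, a client can keep the `id` and look up the name only when it needs to show one. A minimal sketch, assuming `jq` is installed; the function name `current_role_name` is hypothetical.

```bash
# Hypothetical helper: resolve a stored role ID to its current display name.
# Assumes jq is installed and ANTHROPIC_API_KEY is set.
current_role_name() {
  local body
  # Capture the body first so that a failed request is reported to the caller.
  body=$(curl -sS --fail \
      "https://api.anthropic.com/v1/organizations/rbac_roles/$1" \
      -H 'anthropic-version: 2026-10-21' \
      -H "Authorization: Bearer $ANTHROPIC_API_KEY") || return 1
  printf '%s\n' "$body" | jq -r '.display_name'
}
```

Call it with the stored ID, for example `current_role_name "$RBAC_ROLE_ID"`. A rename then changes only the label, not which role the client refers to.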

### Beta RBAC Role Source

- `BetaRBACRoleSource = BetaRBACRoleSourceBuiltIn or BetaRBACRoleSourceCustom`

  - `BetaRBACRoleSourceBuiltIn object`

    - `type: "built_in"`

      Anthropic provisions the RBAC Role, and the organization's administrators cannot change or delete it.

      default: built_in

  - `BetaRBACRoleSourceCustom object`

    - `type: "custom"`

      The organization's administrators can change and delete the RBAC Role.

      default: custom
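
More values of `type` may be added, so a client should match each known value explicitly and keep a separate branch for anything else. A minimal sketch follows; the function name `role_editability` and its output labels are hypothetical.

```bash
# Hypothetical helper: report whether administrators can change a role,
# given the value of its source.type field.
role_editability() {
  case "$1" in
    built_in) echo "read-only" ;;  # administrators cannot change or delete it
    custom)   echo "editable" ;;   # administrators can change and delete it
    *)        echo "unknown" ;;    # an unrecognized type: do not assume it is custom
  esac
}

role_editability built_in  # prints "read-only"
```

With `jq` installed and a role saved to a hypothetical `role.json`, the call could be `role_editability "$(jq -r '.source.type' role.json)"`.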

### Beta RBAC Role Source Built In

- `BetaRBACRoleSourceBuiltIn object`

  - `type: "built_in"`

    Anthropic provisions the RBAC Role, and the organization's administrators cannot change or delete it.

    default: built_in

### Beta RBAC Role Source Custom

- `BetaRBACRoleSourceCustom object`

  - `type: "custom"`

    The organization's administrators can change and delete the RBAC Role.

    default: custom

## RBAC Roles › Permissions

### List RBAC Role Permissions

**GET** `/v1/organizations/rbac_roles/{rbac_role_id}/permissions`

List the permissions an RBAC Role grants.

The RBAC Roles API is available to Claude Enterprise organizations only.

#### Path parameters

- `rbac_role_id: string`

  ID of the RBAC Role.

#### Query parameters

- `limit: optional number`

  Number of items to return per page.

  Defaults to `20`. Ranges from `1` to `1000`.

  default: 20, minimum: 1, maximum: 1000

- `page: optional string`

  To fetch the next page, set this to the `next_page` token from the previous response.

#### Headers

- `"anthropic-version": optional string`

  The version of the Claude API you want to use.

  Read more about [versioning and our version history](https://platform.claude.com/docs/en/api/versioning?sdk=http).

#### Returns

- `data: array of BetaRBACRolePermission`

  - `type: "rbac_role_permission"`

    Object type.

    For RBAC Role Permissions, this is always `"rbac_role_permission"`.

    default: rbac_role_permission

  - `action: string`

    Action the permission grants on the resource.

    The set of possible actions depends on the resource type.

    An `organization` grant carries a product-feature entitlement (for example
    `chat`), an admin-panel permission entitlement (`permission_*`), or a
    blanket capability-access mode. The mode `capability_access_all` grants
    every product-feature entitlement except `inference_hooks_inspection`,
    which a role holds only through its own row. The mode
    `capability_access_all_ga` grants the subset of those entitlements that
    covers stable features, as that subset stands at permission-check time.
    Neither mode grants model-access entitlements. A consumer enumerating a
    role's per-feature grants should treat a blanket row as granting every
    product-feature entitlement it covers; otherwise it will under-report the
    role's effective access.

    A `connector_tool` grant carries a tool-access action (`use` or
    `always_allow`). A `connector_scope` grant carries the scope action `grant`
    (the role may receive the named OAuth scope when tokens are minted for the
    connector). `connector` and `all_connectors` grants carry a tool-access
    action, the scope action, or an authentication-method action
    (`interactive` or `managed`).

  - `resource: BetaRBACOrganizationPermissionResource or BetaRBACConnectorToolPermissionResource or BetaRBACConnectorScopePermissionResource or 2 more`

    What the permission applies to.

    A tagged union: `type` names the kind of resource and determines which
    identifier fields are present.

    - `BetaRBACOrganizationPermissionResource object`

      - `type: "organization"`

        Kind of resource the permission applies to.

        default: organization

      - `organization_id: string`

        UUID of the organization the permission applies to.

    - `BetaRBACConnectorToolPermissionResource object`

      - `type: "connector_tool"`

        Kind of resource the permission applies to.

        default: connector_tool

      - `connector_id: string`

        ID of the connector the permission applies to.

      - `tool_name: string`

        Published name of the connector tool the permission applies to.

        When the published name contains characters outside `[a-zA-Z0-9_-]` (or
        collides with a reserved form), the server encodes it into a stable
        `{prefix}_{32-hex}` form: a shortened, readable prefix of the name plus
        a hash. The published name cannot be recovered from this form.

    - `BetaRBACConnectorScopePermissionResource object`

      - `type: "connector_scope"`

        Kind of resource the permission applies to.

        default: connector_scope

      - `connector_id: string`

        ID of the connector the permission applies to.

      - `scope: string`

        OAuth scope the permission names. The role may receive this scope when
        tokens are minted for the connector.

        Subject to the same encoding rule as `tool_name`: a scope containing
        characters outside `[a-zA-Z0-9_-]` (or colliding with a reserved form)
        appears server-encoded in a stable `{prefix}_{32-hex}` form. OAuth
        scopes routinely contain `:` and `/`, so most appear encoded.

    - `BetaRBACConnectorPermissionResource object`

      - `type: "connector"`

        Kind of resource the permission applies to.

        default: connector

      - `connector_id: string`

        ID of the connector the permission applies to.

    - `BetaRBACAllConnectorsPermissionResource object`

      - `type: "all_connectors"`

        Kind of resource the permission applies to.

        default: all_connectors

- `has_more: boolean`

  Indicates whether there are more results beyond this page.

- `next_page: string or null`

  Opaque cursor for the next page. Pass it as the `page` parameter on the next
  request.
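
The rule for blanket rows in `action` can be sketched as an expansion step over a role's `organization` grants. The feature lists here are assumptions: `feature_a` and `feature_b` are placeholders, the caller has to supply the real lists, and the stable subset can change over time. The function name `effective_features` is hypothetical.

```bash
# Assumption: placeholder feature lists; feature_a and feature_b are not real names.
ALL_FEATURES="chat feature_a feature_b inference_hooks_inspection"
STABLE_FEATURES="chat feature_a"

# Hypothetical helper: read organization actions on stdin (one per line) and
# print them with blanket rows expanded, sorted and without duplicates.
effective_features() {
  local action covered feature
  while IFS= read -r action; do
    case "$action" in
      capability_access_all)    covered=$ALL_FEATURES ;;
      capability_access_all_ga) covered=$STABLE_FEATURES ;;
      ""|permission_*)          continue ;;                  # skip blanks and admin-panel rows
      *)                        echo "$action"; continue ;;  # pass other rows through as-is
    esac
    for feature in $covered; do
      # Blanket modes never grant this entitlement; it needs its own row.
      [ "$feature" = "inference_hooks_inspection" ] || echo "$feature"
    done
  done | sort -u
}

# Prints chat, feature_a, and feature_b on separate lines.
printf '%s\n' capability_access_all | effective_features
```

With `jq` installed and a response saved to a hypothetical `permissions.json`, the input could come from `jq -r '.data[] | select(.resource.type == "organization") | .action' permissions.json`.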

#### Errors

Each code below is the value of `error.details.error_code` in the response body.

In addition to these codes, any method can return the general [HTTP errors](https://platform.claude.com/docs/en/api/errors?sdk=http).

- `organization_type_not_supported` (HTTP status 400)

  The endpoint does not support the organization's type. Each endpoint's description says which organization types it supports.

- `parent_organization_required` (HTTP status 400)

  The endpoint serves only organizations that belong to a parent organization, and this organization belongs to none.

- `rbac_role_not_found` (HTTP status 404)

  No RBAC Role with this ID was found.

#### Example

```bash
curl "https://api.anthropic.com/v1/organizations/rbac_roles/$RBAC_ROLE_ID/permissions" \
    -H 'anthropic-version: 2026-10-21' \
    -H "Authorization: Bearer $ANTHROPIC_API_KEY"
```

##### Response (200)

```json
{
  "data": [
    {
      "action": "use",
      "resource": {
        "organization_id": "3c4f5e6d-7a8b-49c0-9d1e-2f3a4b5c6d7e",
        "type": "organization"
      },
      "type": "rbac_role_permission"
    }
  ],
  "has_more": true,
  "next_page": "eyJjdXJzb3IiOiAicmJhY19yb2xlXzAxIn0"
}
```
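
Because `resource` is a tagged union, a client should branch on `resource.type` before reading any identifier field. The sketch here prints one line per permission and adds a check for values of `tool_name` or `scope` that look server-encoded. It assumes `jq` is installed; both function names and the output wording are hypothetical, and the encoding check is only a pattern match on the `{prefix}_{32-hex}` shape.

```bash
# Hypothetical helper: read a permissions response on stdin and print one
# line per row, using only the fields present for each resource type.
# Assumes jq is installed.
describe_permissions() {
  jq -r '.data[] | .action + " on " + (.resource |
    if .type == "organization" then "organization " + .organization_id
    elif .type == "connector_tool" then "tool " + .tool_name + " of " + .connector_id
    elif .type == "connector_scope" then "scope " + .scope + " of " + .connector_id
    elif .type == "connector" then "connector " + .connector_id
    elif .type == "all_connectors" then "all connectors"
    else "unknown resource type " + .type
    end)'
}

# Hypothetical heuristic: succeed when a value ends in an underscore followed
# by 32 hex digits. It cannot recover the published name.
looks_encoded() {
  printf '%s\n' "$1" | grep -Eq '^.+_[0-9a-fA-F]{32}$'
}
```

The encoded form is stable, so a client can still compare it across responses, but it should not expect an encoded value to equal the published tool name or OAuth scope.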