---
title: RBAC Roles
url: https://platform.claude.com/docs/en/api/beta/organization/connectors/rbac_roles
---

# RBAC Roles

## List Connector RBAC Roles

**GET** `/v1/organizations/connectors/{connector_id}/rbac_roles`

List what each of the organization's RBAC Roles grants for one Connector.

The response has one entry per RBAC Role in the organization, whether or not the role
grants the Connector, in the order the List RBAC Roles endpoint returns the roles. RBAC
Roles limit only members whose organization role is `managed`. Such a member may use the
Connector when any RBAC Role they hold grants it, subject to the Connector's `enabled`
switch and `tool_policies`, which still apply. An organization with no RBAC Roles gets
an empty list. To read a role's `display_name`, use the Get RBAC Role endpoint, which
requires its own scopes.
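
A minimal sketch of the "any role grants it" rule follows. The function `rbac_access` and its output words are hypothetical. It assumes that `allow`, `ask`, and `custom` each count as a grant, and that you already know which RBAC Roles the member holds. It does not check `enabled` or `tool_policies`.

```bash
# Hypothetical helper: combine the permission values of the roles one member holds.
# Usage: rbac_access ORG_ROLE [PERMISSION...]
rbac_access() {
  local org_role="$1" result=not_granted permission
  shift

  # RBAC Roles limit only members whose organization role is "managed".
  if [ "$org_role" != managed ]; then
    echo not_limited
    return 0
  fi

  for permission in "$@"; do
    case $permission in
      # Assumption: these three values count as a grant; one is enough.
      allow | ask | custom)
        echo granted
        return 0
        ;;
      # An unread role might grant the connector, so the answer stays open.
      unknown) result=undetermined ;;
    esac
  done
  echo "$result"
}

rbac_access managed blocked ask      # prints granted
rbac_access managed blocked unknown  # prints undetermined
```

A result of `granted` covers only the RBAC check; the Connector's own settings can still restrict use.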

An entry's `permission` is `unknown` when this endpoint could not determine that role's
access, either because the role holds more permissions than this endpoint reads or
because the role was no longer found when its permissions were read. Do not treat
`unknown` as `blocked`. Request the page again, and if the value persists, list that
role's permissions with the List RBAC Role Permissions endpoint, which requires one of
its own scopes, such as `read:org_audit`.
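
The retry step could look like the sketch below, which prints the roles that are `unknown` on two consecutive reads. Both function names are hypothetical. It assumes `jq` is installed, `ANTHROPIC_API_KEY` holds an accepted credential, and all roles fit on one page of 100.

```bash
# Hypothetical helper: print the IDs of roles whose permission is "unknown".
# Assumption: jq is installed and one page of 100 entries covers every role.
unknown_roles() {
  local body
  body=$(curl -fsS \
    "https://api.anthropic.com/v1/organizations/connectors/$1/rbac_roles?limit=100" \
    -H 'anthropic-version: 2026-10-21' \
    -H 'anthropic-beta: ce-connectors-2026-09-16' \
    -H "Authorization: Bearer $ANTHROPIC_API_KEY") || return 1
  printf '%s\n' "$body" |
    jq -r '.data[] | select(.permission == "unknown") | .rbac_role_id'
}

# Hypothetical helper: print the roles that are "unknown" on both of two reads.
persistent_unknown_roles() {
  local first second
  first=$(unknown_roles "$1") || return 1
  [ -n "$first" ] || return 0 # nothing unresolved, so skip the second read

  second=$(unknown_roles "$1") || return 1
  # Keep IDs present in both reads; grep exits 1 when none match, which is fine here.
  printf '%s\n' "$second" | grep -Fx -e "$first" || true
}
```

Each ID that `persistent_unknown_roles "$CONNECTOR_ID"` prints is a candidate for the List RBAC Role Permissions endpoint.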

**Accepted credentials:** an Admin API key with the `read:connectors` or `read:org_audit` scope, or a Compliance Access Key with the `read:compliance_org_data` scope. The `read:compliance_org_data` scope is accepted only while the Compliance API is enabled.

Every request must include the beta header `anthropic-beta: ce-connectors-2026-09-16`. A request without it returns `404`, exactly as if the endpoint did not exist. The Connectors API is in beta and is available to Claude Enterprise organizations only. It is not available to Claude Platform (Claude Console) organizations, or to organizations with HIPAA readiness enabled.
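
Because a missing beta header looks the same as a missing endpoint, a small probe that always sends the header can rule that cause out. This is a sketch: `probe_access` and its messages are hypothetical, and the remaining causes it suggests for a `404` are assumptions to check, not a complete list.

```bash
# Hypothetical helper: request one entry and report on the HTTP status code.
probe_access() {
  local code
  # -o /dev/null discards the body; -w prints only the status code.
  code=$(curl -sS -o /dev/null -w '%{http_code}' \
    "https://api.anthropic.com/v1/organizations/connectors/$1/rbac_roles?limit=1" \
    -H 'anthropic-version: 2026-10-21' \
    -H 'anthropic-beta: ce-connectors-2026-09-16' \
    -H "Authorization: Bearer $ANTHROPIC_API_KEY") || return 1

  case $code in
    200) echo "ok" ;;
    # The beta header was sent, so it is not the cause.
    # Assumption: the ID or the API's availability are the likely remaining causes.
    404) echo "404: check the connector ID and whether the API is available to this organization" ;;
    *) echo "unexpected status $code" ;;
  esac
}
```

Call it as `probe_access "$CONNECTOR_ID"`.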

### Path parameters

- `connector_id: string`

  ID of the Connector (prefixed `mcpsrv_`).

### Query parameters

- `limit: optional number`

  Page size; default 20, max 100.

  default: 20, minimum: 1, maximum: 100

- `organization_id: optional string`

  The organization to read, given as its UUID or its `org_`-prefixed ID; a value in neither form returns a 400. A `read:compliance_org_data` or `read:org_audit` key created for all of a parent organization's linked organizations may pass a child organization of that parent, which is then read instead of the organization the key was created in. An organization that is not a child of the key's parent, or where the Connectors API is not available, returns a 404. Any other key may pass only its own organization's ID; another organization returns a 404. A key with no organization of its own must always pass `organization_id`.

- `page: optional string`

  Opaque cursor from a previous response's `next_page`.
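
The three query parameters combine in a pagination loop such as this sketch. The function name is hypothetical, and the code assumes that `jq` is installed and that a `null` `next_page` marks the last page.

```bash
# Hypothetical helper: print every entry, one JSON object per line.
# Usage: list_connector_rbac_roles CONNECTOR_ID [ORGANIZATION_ID]
list_connector_rbac_roles() {
  local connector_id="$1" organization_id="${2:-}" page="" body

  while :; do
    # Rebuild the query arguments for each request; 100 is the maximum page size.
    set -- --data-urlencode "limit=100"
    if [ -n "$organization_id" ]; then
      set -- "$@" --data-urlencode "organization_id=$organization_id"
    fi
    if [ -n "$page" ]; then
      set -- "$@" --data-urlencode "page=$page"
    fi

    # -G sends the --data-urlencode values as the query string of a GET request.
    body=$(curl -fsS -G \
      "https://api.anthropic.com/v1/organizations/connectors/$connector_id/rbac_roles" \
      "$@" \
      -H 'anthropic-version: 2026-10-21' \
      -H 'anthropic-beta: ce-connectors-2026-09-16' \
      -H "Authorization: Bearer $ANTHROPIC_API_KEY") || return 1

    printf '%s\n' "$body" | jq -c '.data[]'

    # Assumption: a null next_page means there are no more pages.
    page=$(printf '%s\n' "$body" | jq -r '.next_page // empty')
    [ -n "$page" ] || break
  done
}
```

The cursor is opaque, so the loop URL-encodes it and passes it back unchanged instead of parsing it.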

### Headers

- `"anthropic-beta": array of AnthropicBeta`

  This endpoint is in beta: requests must send `ce-connectors-2026-09-16` in this header.

  - `string`

  - `"computer-use-2024-10-22"`

  - `"computer-use-2025-01-24"`

  - `"output-128k-2025-02-19"`

  - `"mcp-client-2025-04-04"`

  - `"mcp-client-2025-11-20"`

  - `"dev-full-thinking-2025-05-14"`

  - `"interleaved-thinking-2025-05-14"`

  - `"code-execution-2025-05-22"`

  - `"context-1m-2025-08-07"`

  - `"context-management-2025-06-27"`

  - `"model-context-window-exceeded-2025-08-26"`

  - `"fast-mode-2026-02-01"`

  - `"output-300k-2026-03-24"`

  - `"user-profiles-2026-03-24"`

  - `"user-profiles-2026-08-18"`

  - `"user-profiles-2026-09-04"`

  - `"advisor-tool-2026-03-01"`

  - `"managed-agents-2026-04-01"`

  - `"dreaming-2026-04-21"`

  - `"thinking-token-count-2026-05-13"`

  - `"server-side-fallback-2026-06-01"`

  - `"server-side-fallback-2026-07-01"`

  - `"fallback-credit-2026-06-01"`

  - `"fallback-credit-2026-07-01"`

  - `"agent-memory-2026-07-22"`

  - `"mid-conversation-tool-changes-2026-07-01"`

  - `"compact-2026-01-12"`

  - `"computer-use-2025-11-24"`

  - `"mcp-tunnels-2026-06-22"`

  - `"structured-outputs-2025-11-13"`

  - `"task-budgets-2026-03-13"`

  - `"thinking-display-updates-2026-08-18"`

  - `"mid-conversation-output-config-2026-07-01"`

  - `"thinking-binding-controls-2026-08-01"`

  - `"mid-conversation-system-clear-at-2026-08-21"`

  - `"compact-2026-09-04"`

  - `"inline-tools-2026-09-15"`

  - `"mcp-client-2026-09-15"`

  - `"ce-plugins-2026-09-01"`

  - `"spend-limit-reads-2026-09-26"`

  - `"telemetry-destinations-2026-08-11"`

  - `"webhooks-2026-10-07"`

  - `"admin-user-sign-out-2026-10-08"`

  - `"message-threads-2026-08-12"`

  - `"analytics-usage-cost-2026-08-24"`

  - `"experimental-claude-tag-2026-10-21"`

  - `"admin-ip-allowlist-2026-10-22"`

  - `"ce-claude-code-managed-settings-2026-10-06"`

  - `"ce-connectors-2026-09-16"`

  - `"ce-project-tags-2026-10-09"`

  - `"efs-2026-10-01"`

  - `"google-managed-data-controls-2026-09-01"`

  - `"mcp-client-2026-11-21"`

  - `"platform-efs-attestation-2026-11-05"`

  - `"resumption-2026-10-08"`

  - `"thinking-display-titles-2026-12-01"`

  - `"user-profiles-billing-2026-10-01"`

### Returns

- `data: array of BetaConnectorRBACRole`

  - `type: "connector_rbac_role"`

    Object type. Always `connector_rbac_role`.

    default: connector_rbac_role

  - `connector_id: string`

    Tagged ID of the connector (`mcpsrv_` prefix).

  - `granted_via: "all_connectors" or "connector" or null`

    `null` when `permission` is `blocked` or `unknown`. Otherwise, `connector` when the role has a tool-access grant on this connector or one of its tools, and `all_connectors` when only the role's grant on all connectors covers it. The field says where a grant exists, not which grant set the permission level.

    - `"all_connectors"`

    - `"connector"`

  - `permission: "allow" or "ask" or "blocked" or 2 more`

    `allow` (members need not approve each tool call), `ask` (members approve tool calls), `blocked` (the role does not grant the connector), `custom` (the role grants some of the connector's tools individually), or `unknown` (this endpoint did not read the role's grants, either because the role holds more permissions than this endpoint reads or because the role was no longer found when its grants were read; list them with the List RBAC Role Permissions endpoint).

    - `"allow"`

    - `"ask"`

    - `"blocked"`

    - `"custom"`

    - `"unknown"`

  - `rbac_role_id: string`

    Tagged ID of the RBAC Role (`rbac_role_` prefix), as the RBAC Roles endpoints list it.

- `next_page: string or null`

  Token to pass as `page` in the next request to retrieve the next page of data.
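
The `permission` and `granted_via` fields are read together, as this sketch shows. The function `describe_entry` and its messages are hypothetical, and it assumes a JSON `null` is passed as the literal string `null`.

```bash
# Hypothetical helper: summarize one entry from its two access fields.
# Usage: describe_entry PERMISSION GRANTED_VIA   (assumes JSON null is passed as "null")
describe_entry() {
  case "$1/$2" in
    # granted_via is null for both of these, but they mean different things.
    blocked/null) echo "not granted" ;;
    unknown/null) echo "undetermined" ;;
    # granted_via says where a grant exists, not which grant set the level.
    allow/connector | ask/connector | custom/connector)
      echo "$1 (grant on this connector or its tools)"
      ;;
    allow/all_connectors | ask/all_connectors)
      echo "$1 (grant on all connectors only)"
      ;;
    # Any other pairing falls outside the field descriptions, so report it.
    *)
      echo "unexpected combination: $1/$2" >&2
      return 1
      ;;
  esac
}

describe_entry allow all_connectors  # prints allow (grant on all connectors only)
describe_entry unknown null          # prints undetermined
```

A `null` `granted_via` alone does not mean the role is blocked, so the sketch always checks `permission` as well.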

### Example

```bash
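# CONNECTOR_ID is the Connector's mcpsrv_-prefixed ID; ANTHROPIC_API_KEY is an accepted credential.
curl "https://api.anthropic.com/v1/organizations/connectors/$CONNECTOR_ID/rbac_roles" \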
    -H 'anthropic-version: 2026-10-21' \
    -H 'anthropic-beta: ce-connectors-2026-09-16' \
    -H "Authorization: Bearer $ANTHROPIC_API_KEY"
```

#### Response (200)

```json
{
  "data": [
    {
      "connector_id": "connector_id",
      "granted_via": "all_connectors",
      "permission": "allow",
      "rbac_role_id": "rbac_role_id",
      "type": "connector_rbac_role"
    }
  ],
  "next_page": "next_page"
}
```

## Domain types

### Beta Connector RBAC Role

- `BetaConnectorRBACRole object`

  One of the organization's RBAC Roles, paired with what it grants for the connector.
  RBAC Roles limit only members whose organization role is `managed`. Such members can
  use the connector when any RBAC Role they hold grants it; the connector's `enabled`
  switch and `tool_policies` still apply.

  - `type: "connector_rbac_role"`

    Object type. Always `connector_rbac_role`.

    default: connector_rbac_role

  - `connector_id: string`

    Tagged ID of the connector (`mcpsrv_` prefix).

  - `granted_via: "all_connectors" or "connector" or null`

    `null` when `permission` is `blocked` or `unknown`. Otherwise, `connector` when the role has a tool-access grant on this connector or one of its tools, and `all_connectors` when only the role's grant on all connectors covers it. The field says where a grant exists, not which grant set the permission level.

    - `"all_connectors"`

    - `"connector"`

  - `permission: "allow" or "ask" or "blocked" or 2 more`

    `allow` (members need not approve each tool call), `ask` (members approve tool calls), `blocked` (the role does not grant the connector), `custom` (the role grants some of the connector's tools individually), or `unknown` (this endpoint did not read the role's grants, either because the role holds more permissions than this endpoint reads or because the role was no longer found when its grants were read; list them with the List RBAC Role Permissions endpoint).

    - `"allow"`

    - `"ask"`

    - `"blocked"`

    - `"custom"`

    - `"unknown"`

  - `rbac_role_id: string`

    Tagged ID of the RBAC Role (`rbac_role_` prefix), as the RBAC Roles endpoints list it.