---
title: Record Heartbeat
url: https://platform.claude.com/docs/en/api/beta/environments/work/heartbeat
---

# Record Heartbeat

**POST** `/v1/environments/{environment_id}/work/{work_id}/heartbeat`

Note: the pre-built environment worker provided in the SDKs and CLI calls these endpoints automatically to orchestrate sessions with self-hosted sandbox environments. They are included here as a reference; you do not need to invoke them directly.

Record a heartbeat for a work item to maintain the lease.

## Path parameters

- `environment_id: string`

- `work_id: string`

## Query parameters

- `desired_ttl_seconds: optional number`

  Desired time to live (TTL) for the lease, in seconds. The TTL actually applied is returned as `ttl_seconds`.

- `expected_last_heartbeat: optional string`

  Expected `last_heartbeat` value for a conditional update (optimistic concurrency). For the first heartbeat, use the literal `NO_HEARTBEAT` to claim an unclaimed lease. For subsequent heartbeats, echo the server's previous `last_heartbeat` value exactly. The server returns 412 Precondition Failed if the stored value doesn't match. It does not compare the value when the work item is `stopping` or `stopped`.
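
Both parameters go in the query string. A minimal sketch of sending them is given here, assuming the direct API host and the same headers as this page's first example; the function name `send_heartbeat`, the TTL of 60 seconds, and the timestamp are hypothetical.

```bash
# Hypothetical helper: send_heartbeat EXPECTED_LAST_HEARTBEAT TTL_SECONDS
send_heartbeat() {
  # -G moves the --data-urlencode pairs into the query string;
  # -X POST keeps the request method as POST.
  curl -sS -G -X POST \
      "https://api.anthropic.com/v1/environments/$ENVIRONMENT_ID/work/$WORK_ID/heartbeat" \
      --data-urlencode "expected_last_heartbeat=$1" \
      --data-urlencode "desired_ttl_seconds=$2" \
      -H 'Content-Length: 0' \
      -H 'anthropic-version: 2026-10-21' \
      -H 'anthropic-beta: managed-agents-2026-04-01' \
      -H "Authorization: Bearer $ANTHROPIC_API_KEY"
}

# First heartbeat claims the lease (60 is an illustrative TTL):
#   send_heartbeat NO_HEARTBEAT 60
# Later heartbeats echo the previous last_heartbeat (illustrative timestamp):
#   send_heartbeat '2026-01-01T00:00:00+00:00' 60
```

Percent-encoding the value matters because an RFC 3339 timestamp can carry a `+` offset, and an unencoded `+` in a query string is commonly decoded as a space, which would no longer match the stored value.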

## Headers

- `"anthropic-version": optional string`

  The version of the Claude API you want to use.

  Read more about [versioning and our version history](https://platform.claude.com/docs/en/api/versioning?sdk=http).

- `"anthropic-beta": optional array of AnthropicBeta`

  Optional header to specify the beta version(s) you want to use.

  - `string`

  - `"computer-use-2024-10-22"`

  - `"computer-use-2025-01-24"`

  - `"output-128k-2025-02-19"`

  - `"mcp-client-2025-04-04"`

  - `"mcp-client-2025-11-20"`

  - `"dev-full-thinking-2025-05-14"`

  - `"interleaved-thinking-2025-05-14"`

  - `"code-execution-2025-05-22"`

  - `"context-1m-2025-08-07"`

  - `"context-management-2025-06-27"`

  - `"model-context-window-exceeded-2025-08-26"`

  - `"fast-mode-2026-02-01"`

  - `"output-300k-2026-03-24"`

  - `"user-profiles-2026-03-24"`

  - `"user-profiles-2026-08-18"`

  - `"user-profiles-2026-09-04"`

  - `"advisor-tool-2026-03-01"`

  - `"managed-agents-2026-04-01"`

  - `"dreaming-2026-04-21"`

  - `"thinking-token-count-2026-05-13"`

  - `"server-side-fallback-2026-06-01"`

  - `"server-side-fallback-2026-07-01"`

  - `"fallback-credit-2026-06-01"`

  - `"fallback-credit-2026-07-01"`

  - `"agent-memory-2026-07-22"`

  - `"mid-conversation-tool-changes-2026-07-01"`

  - `"compact-2026-01-12"`

  - `"computer-use-2025-11-24"`

  - `"mcp-tunnels-2026-06-22"`

  - `"structured-outputs-2025-11-13"`

  - `"task-budgets-2026-03-13"`

  - `"thinking-display-updates-2026-08-18"`

  - `"mid-conversation-output-config-2026-07-01"`

  - `"thinking-binding-controls-2026-08-01"`

  - `"mid-conversation-system-clear-at-2026-08-21"`

  - `"compact-2026-09-04"`

  - `"inline-tools-2026-09-15"`

  - `"mcp-client-2026-09-15"`

  - `"ce-plugins-2026-09-01"`

  - `"spend-limit-reads-2026-09-26"`

  - `"telemetry-destinations-2026-08-11"`

  - `"webhooks-2026-10-07"`

  - `"admin-user-sign-out-2026-10-08"`

  - `"message-threads-2026-08-12"`

  - `"analytics-usage-cost-2026-08-24"`

  - `"experimental-claude-tag-2026-10-21"`

  - `"admin-ip-allowlist-2026-10-22"`

  - `"ce-claude-code-managed-settings-2026-10-06"`

  - `"ce-connectors-2026-09-16"`

  - `"ce-project-tags-2026-10-09"`

  - `"efs-2026-10-01"`

  - `"google-managed-data-controls-2026-09-01"`

  - `"mcp-client-2026-11-21"`

  - `"platform-efs-attestation-2026-11-05"`

  - `"resumption-2026-10-08"`

  - `"thinking-display-titles-2026-12-01"`

  - `"user-profiles-billing-2026-10-01"`
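
Because `anthropic-beta` is an array, a request may need more than one value. A small sketch follows; the header accepts a comma-separated list, the helper name `join_betas` is hypothetical, and the second beta is chosen only to illustrate the format, not because this endpoint needs it.

```bash
# Hypothetical helper: join its arguments with commas.
# The body runs in a subshell so the IFS change does not leak out.
join_betas() (
  IFS=,
  printf '%s\n' "$*"
)

# Multiple betas are sent as one comma-separated header value.
beta_header="anthropic-beta: $(join_betas managed-agents-2026-04-01 context-management-2025-06-27)"
echo "$beta_header"
# prints: anthropic-beta: managed-agents-2026-04-01,context-management-2025-06-27
```

The resulting string can be passed to curl as `-H "$beta_header"`.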

## Returns

- `BetaSelfHostedWorkHeartbeatResponse object`

  Response after recording a heartbeat for a work item.

  - `type: "work_heartbeat"`

    The type of response

    default: work_heartbeat

  - `last_heartbeat: string`

    RFC 3339 timestamp of the most recent heartbeat recorded for this work item, or an empty string if none has been recorded

  - `lease_extended: boolean`

    Whether the heartbeat succeeded in extending the lease

  - `state: "queued" or "starting" or "active" or 2 more`

    Current state of the work item

    - `"queued"`

    - `"starting"`

    - `"active"`

    - `"stopping"`

    - `"stopped"`

  - `ttl_seconds: number`

    Effective TTL applied to the lease, in seconds
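
One way a worker might act on these fields is sketched here. The policy is an assumption, not the documented behavior of the pre-built worker: it shuts down on `stopping` or `stopped`, reports a lease that was not extended, and otherwise waits a third of an integer `ttl_seconds` before the next heartbeat. The names `json_field` and `next_action` and the sample values are hypothetical.

```bash
# Hypothetical helper: read one scalar field from a flat JSON object on stdin.
json_field() {
  tr -d '\n' | sed -n "s/.*\"$1\" *: *\"\{0,1\}\([^\",}]*\).*/\1/p"
}

# Hypothetical helper: print the next step for a heartbeat response body.
next_action() {
  local body="$1" state extended ttl
  state=$(printf '%s' "$body" | json_field state)
  extended=$(printf '%s' "$body" | json_field lease_extended)
  ttl=$(printf '%s' "$body" | json_field ttl_seconds)

  # Assumption: these states mean the worker should wind down.
  case $state in
    stopping|stopped) echo "shutdown"; return 0 ;;
  esac

  if [ "$extended" != true ]; then
    echo "lease-not-extended"
    return 0
  fi

  # Assumption: renew at one third of the TTL, waiting at least 1 second.
  echo "sleep $(( ttl / 3 > 0 ? ttl / 3 : 1 ))"
}

next_action '{"last_heartbeat":"2026-01-01T00:00:00Z","lease_extended":true,"state":"active","ttl_seconds":60,"type":"work_heartbeat"}'
# prints: sleep 20
```

Deriving the interval from the returned `ttl_seconds` rather than from `desired_ttl_seconds` keeps the worker on schedule if the two differ. The `sed` extraction only suits a flat object like this response; a JSON parser such as `jq` is sturdier.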

## Errors

Any method can also return the general [HTTP errors](https://platform.claude.com/docs/en/api/errors?sdk=http).

Each code below is the value of `error.details.error_code` in the response body.

- `heartbeat_precondition_failed` (HTTP status 412)

  `expected_last_heartbeat` does not match the stored heartbeat, so another worker may hold the lease.
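
A minimal sketch of a heartbeat loop that handles this error: it claims the lease with `NO_HEARTBEAT`, echoes each returned `last_heartbeat`, and gives up on a 412. The function name `heartbeat_loop`, the fixed interval argument, the return codes, and the choice to stop rather than retry are assumptions for illustration.

```bash
# Hypothetical helper: heartbeat_loop INTERVAL_SECONDS
# Return codes (assumed convention): 0 = stopping/stopped, 2 = lease lost, 1 = other error.
heartbeat_loop() {
  local expected=NO_HEARTBEAT body code last rc
  body=$(mktemp)
  while :; do
    # Write the response body to a file and capture only the HTTP status.
    code=$(curl -sS -G -X POST -o "$body" -w '%{http_code}' \
        "https://api.anthropic.com/v1/environments/$ENVIRONMENT_ID/work/$WORK_ID/heartbeat" \
        --data-urlencode "expected_last_heartbeat=$expected" \
        -H 'Content-Length: 0' \
        -H 'anthropic-version: 2026-10-21' \
        -H 'anthropic-beta: managed-agents-2026-04-01' \
        -H "Authorization: Bearer $ANTHROPIC_API_KEY") || code=000

    if [ "$code" = 200 ]; then
      if grep -Eq '"state" *: *"(stopping|stopped)"' "$body"; then
        rc=0; break
      fi
      # Echo the server's value verbatim on the next request.
      # Assumption: an empty value means the lease is still unclaimed.
      last=$(sed -n 's/.*"last_heartbeat" *: *"\([^"]*\)".*/\1/p' "$body")
      expected=${last:-NO_HEARTBEAT}
      sleep "$1"
    elif [ "$code" = 412 ] && grep -q '"heartbeat_precondition_failed"' "$body"; then
      echo "heartbeat mismatch: another worker may hold the lease" >&2
      rc=2; break
    else
      echo "heartbeat failed with HTTP status $code" >&2
      rc=1; break
    fi
  done
  rm -f "$body"
  return "$rc"
}

# Usage (20 is an illustrative interval in seconds):
#   heartbeat_loop 20
```

A 412 does not prove that another worker took over: if the server recorded a heartbeat but its response was lost, retrying with the older value would likely produce the same mismatch.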

## Example

```bash
curl "https://api.anthropic.com/v1/environments/$ENVIRONMENT_ID/work/$WORK_ID/heartbeat" \
    -X POST \
    -H 'Content-Length: 0' \
    -H 'anthropic-version: 2026-10-21' \
    -H 'anthropic-beta: managed-agents-2026-04-01' \
    -H "Authorization: Bearer $ANTHROPIC_API_KEY"
```

### Response (200)

```json
{
  "last_heartbeat": "last_heartbeat",
  "lease_extended": true,
  "state": "queued",
  "ttl_seconds": 0,
  "type": "work_heartbeat"
}
```

## Example (Claude Platform on AWS)

```bash
curl "https://aws-external-anthropic.$AWS_REGION.api.aws/v1/environments/$ENVIRONMENT_ID/work/$WORK_ID/heartbeat" \
    -X POST \
    -H 'anthropic-version: 2026-10-21' \
    -H 'anthropic-beta: managed-agents-2026-04-01' \
    --aws-sigv4 "aws:amz:$AWS_REGION:aws-external-anthropic" \
    --user "$AWS_ACCESS_KEY_ID:$AWS_SECRET_ACCESS_KEY" \
    -H "x-amz-security-token: $AWS_SESSION_TOKEN" \
    -H "anthropic-workspace-id: $ANTHROPIC_AWS_WORKSPACE_ID"
```

## Example (Google Cloud, Anthropic managed)

```bash
curl "https://claude.googleapis.com/v1/projects/$ANTHROPIC_GOOGLE_CLOUD_PROJECT/locations/global/workspaces/$ANTHROPIC_GOOGLE_CLOUD_WORKSPACE_ID/invoke/v1/environments/$ENVIRONMENT_ID/work/$WORK_ID/heartbeat" \
    -X POST \
    -H 'Content-Length: 0' \
    -H 'anthropic-version: 2026-10-21' \
    -H 'anthropic-beta: managed-agents-2026-04-01' \
    -H "Authorization: Bearer $(gcloud auth application-default print-access-token)"
```