---
title: Redact a Memory Version (Amazon Bedrock)
url: https://platform.claude.com/docs/en/api/beta/bedrock/memory_stores/memory_versions/redact
---

# Redact a Memory Version (Amazon Bedrock)

**POST** `/anthropic/v1/memory_stores/{memory_store_id}/memory_versions/{memory_version_id}/redact`

Redacts a single version in a memory's history and returns that version.

## Path parameters

- `memory_store_id: string`

  The ID of the memory store that holds the version (`memstore_...`).

- `memory_version_id: string`

  The ID of the memory version to redact (`memver_...`).
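
A minimal sketch of checking both IDs before building the request path. It assumes the path parameters follow the same patterns this page documents for the `memory_store_id` and `id` response fields. The helpers `is_valid_id` and `redact_path` are hypothetical names, not part of the API.

```bash
# Hypothetical helper: succeeds when $2 matches the ID pattern for prefix $1.
# Assumption: path parameters use the same patterns as the response fields.
is_valid_id() {
  printf '%s\n' "$2" | LC_ALL=C grep -Eq "^${1}_(local_)?[0-9A-Za-z]{24}\$"
}

# Hypothetical helper: prints the redact path, or fails if either ID is malformed.
redact_path() {
  is_valid_id memstore "$1" || { echo "invalid memory_store_id: $1" >&2; return 1; }
  is_valid_id memver "$2" || { echo "invalid memory_version_id: $2" >&2; return 1; }
  printf '/anthropic/v1/memory_stores/%s/memory_versions/%s/redact\n' "$1" "$2"
}

redact_path memstore_01Wf3kQ8tZxB2mVr7HcJ4aNd memver_011CZkZBJq5dWxk9fVLNcPht
```

Checking the prefix catches a memory ID (`mem_...`) passed where a version ID (`memver_...`) belongs.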

## Headers

- `"anthropic-version": optional string`

  The version of the Claude API you want to use.

  Read more about [versioning and our version history](https://platform.claude.com/docs/en/api/versioning?sdk=http).

- `"anthropic-beta": optional array of AnthropicBeta`

  Although the header is typed as optional, this endpoint is in beta, so requests must include `managed-agents-2026-04-01` in it.

  - `string`

  - `"computer-use-2024-10-22"`

  - `"computer-use-2025-01-24"`

  - `"output-128k-2025-02-19"`

  - `"mcp-client-2025-04-04"`

  - `"mcp-client-2025-11-20"`

  - `"dev-full-thinking-2025-05-14"`

  - `"interleaved-thinking-2025-05-14"`

  - `"code-execution-2025-05-22"`

  - `"context-1m-2025-08-07"`

  - `"context-management-2025-06-27"`

  - `"model-context-window-exceeded-2025-08-26"`

  - `"fast-mode-2026-02-01"`

  - `"output-300k-2026-03-24"`

  - `"user-profiles-2026-03-24"`

  - `"user-profiles-2026-08-18"`

  - `"user-profiles-2026-09-04"`

  - `"advisor-tool-2026-03-01"`

  - `"managed-agents-2026-04-01"`

  - `"dreaming-2026-04-21"`

  - `"thinking-token-count-2026-05-13"`

  - `"server-side-fallback-2026-06-01"`

  - `"server-side-fallback-2026-07-01"`

  - `"fallback-credit-2026-06-01"`

  - `"fallback-credit-2026-07-01"`

  - `"agent-memory-2026-07-22"`

  - `"mid-conversation-tool-changes-2026-07-01"`

  - `"compact-2026-01-12"`

  - `"computer-use-2025-11-24"`

  - `"mcp-tunnels-2026-06-22"`

  - `"structured-outputs-2025-11-13"`

  - `"task-budgets-2026-03-13"`

  - `"thinking-display-updates-2026-08-18"`

  - `"mid-conversation-output-config-2026-07-01"`

  - `"thinking-binding-controls-2026-08-01"`

  - `"mid-conversation-system-clear-at-2026-08-21"`

  - `"compact-2026-09-04"`

  - `"inline-tools-2026-09-15"`

  - `"mcp-client-2026-09-15"`

  - `"ce-plugins-2026-09-01"`

  - `"spend-limit-reads-2026-09-26"`

  - `"telemetry-destinations-2026-08-11"`

  - `"webhooks-2026-10-07"`

  - `"admin-user-sign-out-2026-10-08"`

  - `"message-threads-2026-08-12"`

  - `"analytics-usage-cost-2026-08-24"`

  - `"experimental-claude-tag-2026-10-21"`

  - `"admin-ip-allowlist-2026-10-22"`

  - `"ce-claude-code-managed-settings-2026-10-06"`

  - `"ce-connectors-2026-09-16"`

  - `"ce-project-tags-2026-10-09"`

  - `"efs-2026-10-01"`

  - `"google-managed-data-controls-2026-09-01"`

  - `"mcp-client-2026-11-21"`

  - `"platform-efs-attestation-2026-11-05"`

  - `"resumption-2026-10-08"`

  - `"thinking-display-titles-2026-12-01"`

  - `"user-profiles-billing-2026-10-01"`
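
One way to make sure the required beta value is always sent is to build the header in one place. This sketch assumes multiple beta values are sent as a single comma-separated header value; `beta_header` is a hypothetical helper name.

```bash
# Hypothetical helper: prints an anthropic-beta header that always starts with
# the required value, then appends any extra values passed as arguments.
# Assumption: multiple values are joined with commas.
beta_header() {
  local value='managed-agents-2026-04-01'
  local flag
  for flag in "$@"; do
    case ",$value," in
      *",$flag,"*) ;;               # already present, skip the duplicate
      *) value="$value,$flag" ;;
    esac
  done
  printf 'anthropic-beta: %s\n' "$value"
}

beta_header  # prints: anthropic-beta: managed-agents-2026-04-01
```

The output can be passed to curl as `-H "$(beta_header)"`.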

## Returns

- `BetaManagedAgentsBedrockMemoryVersion object`

  One entry in a memory's history on Amazon Bedrock, recording a single change and who made it.

  Every change to a memory adds one version, whether it came through the API or through a memory tool. Retrieving a redacted version succeeds, with `content`, `path`, `content_size_bytes`, and `content_sha256` set to `null`. Check `redacted_at` to find out whether a version was redacted.

  - `type: "memory_version"`

  - `id: string`

    Unique identifier for this version (a `memver_...` value).

    pattern: ^memver_(local_)?[0-9A-Za-z]{24}$

  - `content: string or null`

    The memory's UTF-8 text content as of this version. `null` when `view=basic`, when `operation` is `deleted`, or when redacted.

  - `content_sha256: string or null`

    Lowercase hex SHA-256 digest of `content` as of this version (64 characters). `null` when `operation` is `deleted` or when redacted.

  - `content_size_bytes: number or null`

    Size of `content` in bytes as of this version. `null` when `operation` is `deleted` or when redacted.

    format: int32

  - `created_at: string`

    When this version was written.

    format: date-time

  - `created_by: BetaManagedAgentsBedrockMemoryActor`

    Who made this change to the memory. Redacting the version doesn't change this field.

    - `BetaManagedAgentsBedrockSessionActor object`

      A write that an agent made through a memory tool.

      - `type: "session_actor"`

      - `session_id: string`

        ID of the session (`sesn_...`).

      - `session_thread_id: string`

        ID of the thread whose agent made the call (`sthr_...`).

        pattern: ^sthr_(local_)?01[1-9A-HJ-NP-Za-km-z]{22}$

      - `tool_use_id: string`

        The `id` of the call's `agent.tool_use` event (`sevt_...`).

        pattern: ^sevt_(local_)?01[1-9A-HJ-NP-Za-km-z]{22}$

    - `BetaManagedAgentsPersonActor object`

      A person who signed in through an identity provider.

      - `type: "person_actor"`

      - `issuer: string`

        The person's identity provider.

        maxLength: 512

      - `subject: string`

        The person's subject at that identity provider.

        maxLength: 1024

    - `BetaManagedAgentsRoleActor object`

      An IAM role.

      - `type: "role_actor"`

      - `arn: string`

        The IAM role's ARN.

        maxLength: 768

      - `role_id: string`

        The IAM role's unique ID.

        maxLength: 128

    - `BetaManagedAgentsIAMUserActor object`

      An IAM user.

      - `type: "iam_user_actor"`

      - `arn: string`

        The IAM user's ARN at the time of the request. Renaming the user changes its ARN but not its ID.

        maxLength: 768

      - `iam_user_id: string`

        The IAM user's unique ID.

        maxLength: 128

    - `BetaManagedAgentsRootUserActor object`

      The root user of an AWS account.

      - `type: "root_user_actor"`

      - `arn: string`

        The root user's ARN.

        maxLength: 768

  - `memory_id: string`

    The ID of the memory that this version belongs to (`mem_...`). It stays valid as a filter after the memory is deleted.

    pattern: ^mem_(local_)?[0-9A-Za-z]{24}$

  - `memory_store_id: string`

    ID of the memory store this version belongs to (a `memstore_...` value).

    pattern: ^memstore_(local_)?[0-9A-Za-z]{24}$

  - `operation: BetaManagedAgentsMemoryVersionOperation`

    The kind of change this version records: `created`, `modified`, or `deleted`.

    - `"created"`

      The memory was created. This is the first version in any memory's lineage.

    - `"modified"`

      The memory's `content`, `path`, or both were changed via update. Writes the agent makes through the filesystem mount also appear as `modified`.

    - `"deleted"`

      The memory was deleted. The `content`, `content_size_bytes`, and `content_sha256` fields are `null` on this version. The preceding version, while it is retained, records the deleted content's size and hash.

  - `path: string or null`

    The memory's path at the time of this write. `null` when redacted.

  - `redacted_at: string or null`

    When the version was redacted, or `null` if it hasn't been.

    format: date-time

  - `redacted_by: BetaManagedAgentsCallerIdentity or null`

    The caller that redacted this version, or `null` if it has not been redacted. This is never a session actor, because no memory tool redacts versions.

    - `BetaManagedAgentsPersonActor object`

      A person who signed in through an identity provider.

    - `BetaManagedAgentsRoleActor object`

      An IAM role.

    - `BetaManagedAgentsIAMUserActor object`

      An IAM user.

    - `BetaManagedAgentsRootUserActor object`

      The root user of an AWS account.
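
Because `content_sha256` and `content_size_bytes` become `null` once a version is redacted, they are only useful for identifying a version beforehand. A minimal sketch, assuming both fields are computed over the exact UTF-8 bytes of `content` with no normalization, and that GNU `sha256sum` is available. `matches_version` and the sample content are hypothetical.

```bash
# Hypothetical helper: succeeds when file $1 has SHA-256 digest $2 and byte size $3.
# Assumption: the API hashes and measures the raw UTF-8 bytes of `content`.
matches_version() {
  local sha size
  sha=$(sha256sum < "$1" | cut -d ' ' -f 1)  # lowercase hex, 64 characters
  size=$(wc -c < "$1" | tr -d ' ')           # bytes, not characters
  [ "$sha" = "$2" ] && [ "$size" = "$3" ]
}

# Hypothetical content; printf adds no trailing newline, so the file is 3 bytes.
tmp=$(mktemp)
printf 'abc' > "$tmp"
if matches_version "$tmp" ba7816bf8f01cfea414140de5dae2223b00361a396177a9cb410ff61f20015ad 3; then
  echo "match"
fi
rm -f "$tmp"
```

Reading from a file rather than a shell variable matters here: command substitution strips trailing newlines, which would change both the digest and the size.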

## Example

```bash
# Signs the request with AWS SigV4; --aws-sigv4 requires curl 7.75.0 or later.
curl "https://bedrock.$AWS_REGION.amazonaws.com/anthropic/v1/memory_stores/$MEMORY_STORE_ID/memory_versions/$MEMORY_VERSION_ID/redact" \
    -X POST \
    -H 'anthropic-version: 2026-10-21' \
    -H 'anthropic-beta: managed-agents-2026-04-01' \
    --aws-sigv4 "aws:amz:$AWS_REGION:bedrock" \
    --user "$AWS_ACCESS_KEY_ID:$AWS_SECRET_ACCESS_KEY" \
    -H "x-amz-security-token: $AWS_SESSION_TOKEN"
```
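
A session token exists only for temporary AWS credentials. As a sketch, the same request can be wrapped so that `x-amz-security-token` is sent only when `AWS_SESSION_TOKEN` is set. The function name `redact_version` is hypothetical, and `-sS --fail` are added curl options that are not in the request above.

```bash
# Hypothetical wrapper: redact_version STORE_ID VERSION_ID
# Reads AWS_REGION, AWS_ACCESS_KEY_ID, AWS_SECRET_ACCESS_KEY, and (optionally)
# AWS_SESSION_TOKEN from the environment.
redact_version() {
  local store="$1"
  local version="$2"

  # Reuse the positional parameters as the curl argument list.
  # --fail makes curl exit non-zero on HTTP status 400 and above.
  set -- -sS --fail -X POST \
    -H 'anthropic-version: 2026-10-21' \
    -H 'anthropic-beta: managed-agents-2026-04-01' \
    --aws-sigv4 "aws:amz:$AWS_REGION:bedrock" \
    --user "$AWS_ACCESS_KEY_ID:$AWS_SECRET_ACCESS_KEY"

  # Add the token header only when a session token is present.
  if [ -n "${AWS_SESSION_TOKEN:-}" ]; then
    set -- "$@" -H "x-amz-security-token: $AWS_SESSION_TOKEN"
  fi

  curl "$@" "https://bedrock.$AWS_REGION.amazonaws.com/anthropic/v1/memory_stores/$store/memory_versions/$version/redact"
}
```

Call it as `redact_version "$MEMORY_STORE_ID" "$MEMORY_VERSION_ID"`.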

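### Response (200)

The sample values show the object's shape rather than a redacted state. On a redacted version, `path`, `content_sha256`, and `content_size_bytes` are also `null`, and `redacted_at` and `redacted_by` are set.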

```json
{
  "id": "memver_011CZkZBJq5dWxk9fVLNcPht",
  "content": null,
  "content_sha256": "ba7936d94c84d948a2232088f78228f175df6a8353b2d5bc9228eee5794a0024",
  "content_size_bytes": 28,
  "created_at": "2026-03-15T10:00:00Z",
  "created_by": {
    "session_id": "sesn_011CZkZAtmR3yMPDzynEDxu7",
    "session_thread_id": "sthr_011CZkZVWa6oJjw1rgXZpnBt",
    "tool_use_id": "sevt_011CZkZHLu7fYzm1hXNPeRjv",
    "type": "session_actor"
  },
  "memory_id": "mem_011CZkZ9X2dpNyB6YbtxvB6e",
  "memory_store_id": "memstore_01Wf3kQ8tZxB2mVr7HcJ4aNd",
  "operation": "created",
  "path": "/preferences/formatting.md",
  "redacted_at": null,
  "redacted_by": null,
  "type": "memory_version"
}
```
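
A minimal sketch of checking `redacted_at` on a response body, assuming the input is a single memory version object with the key and its value on the same line. `is_redacted` and both sample payloads, including the timestamp, are hypothetical.

```bash
# Hypothetical helper: reads a memory version as JSON on stdin and succeeds
# when redacted_at holds a string (a timestamp) rather than null.
# Assumption: one object per input, key and value on the same line.
is_redacted() {
  grep -Eq '"redacted_at"[[:space:]]*:[[:space:]]*"'
}

# Hypothetical, trimmed payloads: content is null in both.
deleted='{"operation": "deleted", "content": null, "redacted_at": null}'
redacted='{"operation": "created", "content": null, "redacted_at": "2026-03-16T09:00:00Z"}'

for body in "$deleted" "$redacted"; do
  if printf '%s\n' "$body" | is_redacted; then
    echo "redacted"
  else
    echo "not redacted"
  fi
done
```

A `null` `content` is not enough to detect redaction, since it is also `null` for `deleted` versions and when `view=basic`. Where `jq` is available, `jq -e '.redacted_at != null'` performs the same check with a full JSON parser.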