---
title: Redact a Memory Version
url: https://platform.claude.com/docs/en/api/beta/memory_stores/memory_versions/redact
---

# Redact a Memory Version

See the [Amazon Bedrock version](/docs/en/api/http/beta/bedrock/memory_stores/memory_versions/redact.md) of this page.

**POST** `/v1/memory_stores/{memory_store_id}/memory_versions/{memory_version_id}/redact`

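Redacts a memory version. After redaction, the version can still be retrieved, but `redacted_at` is set and `content`, `path`, `content_size_bytes`, and `content_sha256` are `null`.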

## Path parameters

- `memory_store_id: string`

  The ID of the memory store that holds the version (`memstore_...`).

- `memory_version_id: string`

  The ID of the memory version to redact (`memver_...`).
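
Memory IDs (`mem_...`) and memory version IDs (`memver_...`) are easy to mix up, so it can help to check the prefixes before sending a request. Here is a minimal sketch that builds the URL from the two path parameters. The `redact_url` helper and the example IDs are hypothetical, and the check assumes only the prefixes listed above.

```bash
# Hypothetical helper: print the redact URL for a store ID and a version ID.
redact_url() {
  store_id=$1
  version_id=$2

  # Assumption: only the documented prefixes are checked, not the rest of the ID.
  case $store_id in
    memstore_?*) ;;
    *) echo "expected a memstore_ ID, got: $store_id" >&2; return 1 ;;
  esac
  case $version_id in
    memver_?*) ;;
    *) echo "expected a memver_ ID, got: $version_id" >&2; return 1 ;;
  esac

  printf '%s\n' "https://api.anthropic.com/v1/memory_stores/$store_id/memory_versions/$version_id/redact"
}

# Placeholder IDs, not real resources.
redact_url memstore_example memver_example
```

Passing a `mem_...` ID as the second argument fails locally instead of reaching the API.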

## Headers

- `"anthropic-version": optional string`

  The version of the Claude API you want to use.

  Read more about [versioning and our version history](https://platform.claude.com/docs/en/api/versioning?sdk=http).

- `"anthropic-beta": optional array of AnthropicBeta`

  This endpoint is in beta: requests must send `agent-memory-2026-07-22` or `managed-agents-2026-04-01` in this header.

  - `string`

  - `"computer-use-2024-10-22"`

  - `"computer-use-2025-01-24"`

  - `"output-128k-2025-02-19"`

  - `"mcp-client-2025-04-04"`

  - `"mcp-client-2025-11-20"`

  - `"dev-full-thinking-2025-05-14"`

  - `"interleaved-thinking-2025-05-14"`

  - `"code-execution-2025-05-22"`

  - `"context-1m-2025-08-07"`

  - `"context-management-2025-06-27"`

  - `"model-context-window-exceeded-2025-08-26"`

  - `"fast-mode-2026-02-01"`

  - `"output-300k-2026-03-24"`

  - `"user-profiles-2026-03-24"`

  - `"user-profiles-2026-08-18"`

  - `"user-profiles-2026-09-04"`

  - `"advisor-tool-2026-03-01"`

  - `"managed-agents-2026-04-01"`

  - `"dreaming-2026-04-21"`

  - `"thinking-token-count-2026-05-13"`

  - `"server-side-fallback-2026-06-01"`

  - `"server-side-fallback-2026-07-01"`

  - `"fallback-credit-2026-06-01"`

  - `"fallback-credit-2026-07-01"`

  - `"agent-memory-2026-07-22"`

  - `"mid-conversation-tool-changes-2026-07-01"`

  - `"compact-2026-01-12"`

  - `"computer-use-2025-11-24"`

  - `"mcp-tunnels-2026-06-22"`

  - `"structured-outputs-2025-11-13"`

  - `"task-budgets-2026-03-13"`

  - `"thinking-display-updates-2026-08-18"`

  - `"mid-conversation-output-config-2026-07-01"`

  - `"thinking-binding-controls-2026-08-01"`

  - `"mid-conversation-system-clear-at-2026-08-21"`

  - `"compact-2026-09-04"`

  - `"inline-tools-2026-09-15"`

  - `"mcp-client-2026-09-15"`

  - `"ce-plugins-2026-09-01"`

  - `"spend-limit-reads-2026-09-26"`

  - `"telemetry-destinations-2026-08-11"`

  - `"webhooks-2026-10-07"`

  - `"admin-user-sign-out-2026-10-08"`

  - `"message-threads-2026-08-12"`

  - `"analytics-usage-cost-2026-08-24"`

  - `"experimental-claude-tag-2026-10-21"`

  - `"admin-ip-allowlist-2026-10-22"`

  - `"ce-claude-code-managed-settings-2026-10-06"`

  - `"ce-connectors-2026-09-16"`

  - `"ce-project-tags-2026-10-09"`

  - `"efs-2026-10-01"`

  - `"google-managed-data-controls-2026-09-01"`

  - `"mcp-client-2026-11-21"`

  - `"platform-efs-attestation-2026-11-05"`

  - `"resumption-2026-10-08"`

  - `"thinking-display-titles-2026-12-01"`

  - `"user-profiles-billing-2026-10-01"`

- `"anthropic-workspace-id": optional string`

  Optional header to select the Workspace for this request. The value is a Workspace ID (for example, `wrkspc_011CZkZaBF1tNoB5wlCeusgy`).

  Only needed for credentials that can act on more than one Workspace. A credential that belongs to a specific Workspace may omit it; if sent, it must match that Workspace.
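
The header rules above can be sketched as a small function: always send a beta value this endpoint accepts, and add the Workspace header only when one is supplied. The `redact_headers` helper is hypothetical, the version and beta values are the ones used in this page's curl examples, and authentication headers are left out.

```bash
# Hypothetical helper: print one request header per line.
# Optional first argument: a Workspace ID.
redact_headers() {
  printf '%s\n' 'anthropic-version: 2026-10-21'

  # The endpoint is in beta; managed-agents-2026-04-01 is the other accepted value.
  printf '%s\n' 'anthropic-beta: agent-memory-2026-07-22'

  # Send the Workspace header only when a non-empty ID was passed.
  if [ -n "${1:-}" ]; then
    printf 'anthropic-workspace-id: %s\n' "$1"
  fi
}

redact_headers                                  # credential tied to one Workspace
redact_headers wrkspc_011CZkZaBF1tNoB5wlCeusgy  # credential spanning several Workspaces
```

With curl 7.55.0 or later, you can pipe this output into `curl -H @-`, which reads headers from standard input.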

## Returns

- `BetaManagedAgentsMemoryVersion object`

  One entry in a memory's history, recording a single change and who made it.

  Every change to a memory adds one version. Only redaction can change a version after that. Versions belong to the memory store and stay after the memory is deleted. Each version is retained for at least the version retention period after it was written, unless the store itself is deleted.

  Retrieving a redacted version succeeds, with `content`, `path`, `content_size_bytes`, and `content_sha256` set to `null`. Check `redacted_at` to find out whether a version was redacted.

  See the [memory guide](https://platform.claude.com/docs/en/managed-agents/memory?sdk=http#audit-memory-changes) to learn more about memory versions.

  - `type: "memory_version"`

  - `id: string`

    Unique identifier for this version (a `memver_...` value).

  - `created_at: string`

    When this version was written, in RFC 3339 format.

    format: date-time

  - `memory_id: string`

    The ID of the memory that this version belongs to (`mem_...`).

    The ID stays valid after the memory is deleted. Pass it as `memory_id` to [List Memory Versions](https://platform.claude.com/docs/en/api/beta/memory_stores/memory_versions/list?sdk=http) to get the memory's retained versions, including its `deleted` version while the lineage is retained.

  - `memory_store_id: string`

    ID of the memory store this version belongs to (a `memstore_...` value).

  - `operation: BetaManagedAgentsMemoryVersionOperation`

    The kind of mutation this version records: `created`, `modified`, or `deleted`.

    - `"created"`

      The memory was created. This is the first version in any memory's lineage.

    - `"modified"`

      The memory's `content`, `path`, or both were changed via update. Writes the agent makes through the filesystem mount also appear as `modified`.

    - `"deleted"`

      The memory was deleted. The `content`, `content_size_bytes`, and `content_sha256` fields are `null` on this version. The preceding version, while it is retained, records the deleted content's size and hash.

  - `content: optional string or null`

    The memory's UTF-8 text content as of this version. `null` when `view=basic`, when `operation` is `deleted`, or when `redacted_at` is set.

  - `content_sha256: optional string or null`

    Lowercase hex SHA-256 digest of `content` as of this version (64 characters). `null` when `redacted_at` is set or `operation` is `deleted`. Populated regardless of `view` otherwise.

  - `content_size_bytes: optional number or null`

    Size of `content` in bytes as of this version. `null` when `redacted_at` is set or `operation` is `deleted`. Populated regardless of `view` otherwise.

    format: int32

  - `created_by: optional BetaManagedAgentsActor`

    Who made this change to the memory, or `null` if the author wasn't recorded.

    Redacting the version doesn't change this field. A `session_actor` here is an agent that wrote through the store's mounted filesystem at `/mnt/memory/`. The version doesn't record the API key that created that session, so `created_by` identifies who made the change, not who is ultimately responsible for it.

    You can [retrieve the session](https://platform.claude.com/docs/en/api/beta/sessions/retrieve?sdk=http) to learn more about where the change came from.

    - `BetaManagedAgentsSessionActor object`

      An agent acting during a session, for example through the session's mounted filesystem. It names the session itself, not the user or API key that started the session.

      - `type: "session_actor"`

      - `session_id: string`

        ID of the session (a `sesn_...` value). Look up the session via [Retrieve a session](https://platform.claude.com/docs/en/api/beta/sessions/retrieve?sdk=http) for further provenance.

        minLength: 1

    - `BetaManagedAgentsAPIActor object`

      A direct caller of the public API, identified by the API key that authenticated the request.

      - `type: "api_actor"`

      - `api_key_id: string`

        ID of the API key (an `apikey_...` value). This identifies the key, not the secret.

        minLength: 1

    - `BetaManagedAgentsUserActor object`

      A human user, for example acting through the Anthropic Console.

      - `type: "user_actor"`

      - `user_id: string`

        ID of the user (a `user_...` value).

        minLength: 1

    - `BetaManagedAgentsServiceAccountActor object`

      A workload authenticated as a service account, for example via Workload Identity Federation.

      - `type: "service_account_actor"`

      - `service_account_id: string`

        ID of the service account (a `svac_...` value).

        minLength: 1

  - `path: optional string or null`

    The memory's path at the time of this write. `null` if and only if `redacted_at` is set.

  - `redacted_at: optional string or null`

    When the version was redacted, in RFC 3339 format, or `null` if it hasn't been redacted.

    When set, `content`, `path`, `content_size_bytes`, and `content_sha256` are `null`.

    See the [memory guide](https://platform.claude.com/docs/en/managed-agents/memory?sdk=http#redact-a-version) to learn more about redaction.

    format: date-time

  - `redacted_by: optional BetaManagedAgentsActor`

    Who redacted this version, or `null` if it has not been redacted. In practice, this is always an `api_actor`, `user_actor`, or `service_account_actor`, because agents cannot redact versions.
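
Redaction sets `content_sha256` and `content_size_bytes` to `null`, so any check that a version holds the content you mean to remove has to happen first. Here is a minimal sketch of that check against a local copy. The `matches_version` helper and the sample text are hypothetical. It assumes both fields are computed over the raw UTF-8 bytes of `content` and that GNU `sha256sum` is installed.

```bash
# Hypothetical helper: succeed if a local file matches a version's digest and size.
# Arguments: file path, content_sha256, content_size_bytes.
matches_version() {
  file=$1
  expected_sha=$2
  expected_size=$3

  # Assumption: the digest and size cover the raw UTF-8 bytes of content.
  actual_sha=$(sha256sum < "$file" | cut -d ' ' -f 1)
  actual_size=$(wc -c < "$file" | tr -d ' ')  # wc -c counts bytes, not characters

  [ "$actual_sha" = "$expected_sha" ] && [ "$actual_size" = "$expected_size" ]
}

# Sample input: the three bytes "abc" with no trailing newline.
tmp=$(mktemp)
printf '%s' 'abc' > "$tmp"
if matches_version "$tmp" ba7816bf8f01cfea414140de5dae2223b00361a396177a9cb410ff61f20015ad 3; then
  echo "match"
fi
rm -f "$tmp"
```

Reading from a file keeps trailing newlines intact. Shell command substitution strips them, which would change both the digest and the size.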

## Example

```bash
# The request has no body, so Content-Length is 0.
curl "https://api.anthropic.com/v1/memory_stores/$MEMORY_STORE_ID/memory_versions/$MEMORY_VERSION_ID/redact" \
    -X POST \
    -H 'Content-Length: 0' \
    -H 'anthropic-version: 2026-10-21' \
    -H 'anthropic-beta: agent-memory-2026-07-22' \
    -H "Authorization: Bearer $ANTHROPIC_API_KEY"
```

### Response (200)

```json
{
  "id": "id",
  "created_at": "2019-12-27T18:11:19.117Z",
  "memory_id": "memory_id",
  "memory_store_id": "memory_store_id",
  "operation": "created",
  "type": "memory_version",
  "content": "content",
  "content_sha256": "content_sha256",
  "content_size_bytes": 0,
  "created_by": {
    "session_id": "x",
    "type": "session_actor"
  },
  "path": "path",
  "redacted_at": "2019-12-27T18:11:19.117Z",
  "redacted_by": {
    "session_id": "x",
    "type": "session_actor"
  }
}
```
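
To confirm that a redaction took effect, you can check the response against the rules under Returns: `redacted_at` is set, and the four content fields hold no value. Here is a minimal sketch. The `is_redacted` helper and the sample JSON are hypothetical, and the pattern matching assumes each key and the start of its value sit on the same line.

```bash
# Hypothetical helper: read a memory version as JSON on stdin and
# succeed only if it looks redacted.
is_redacted() {
  json=$(cat)

  # redacted_at must hold a string (the timestamp), not null.
  # Assumption: each key and the start of its value are on the same line.
  printf '%s\n' "$json" | grep -Eq '"redacted_at"[[:space:]]*:[[:space:]]*"' || return 1

  # Each of these fields must be null or absent. A string or number value
  # starts with a character other than the "n" of null.
  for field in content path content_size_bytes content_sha256; do
    if printf '%s\n' "$json" | grep -Eq "\"$field\"[[:space:]]*:[[:space:]]*[^n[:space:]]"; then
      return 1
    fi
  done
  return 0
}

# Trimmed sample response, not real API output.
sample='{"redacted_at": "2019-12-27T18:11:19.117Z", "content": null, "path": null}'
if printf '%s\n' "$sample" | is_redacted; then
  echo "redacted"
fi
```

Checking `content` alone is not enough, because it is also `null` for `deleted` versions and when `view=basic`. The sketch uses `grep` to avoid extra dependencies; a JSON parser such as `jq` is sturdier for production scripts.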

## Example (Claude Platform on AWS)

```bash
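# curl signs the request with AWS SigV4. The x-amz-security-token header
# is needed only for temporary (session) credentials.
curl "https://aws-external-anthropic.$AWS_REGION.api.aws/v1/memory_stores/$MEMORY_STORE_ID/memory_versions/$MEMORY_VERSION_ID/redact" \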
    -X POST \
    -H 'anthropic-version: 2026-10-21' \
    -H 'anthropic-beta: agent-memory-2026-07-22' \
    --aws-sigv4 "aws:amz:$AWS_REGION:aws-external-anthropic" \
    --user "$AWS_ACCESS_KEY_ID:$AWS_SECRET_ACCESS_KEY" \
    -H "x-amz-security-token: $AWS_SESSION_TOKEN" \
    -H "anthropic-workspace-id: $ANTHROPIC_AWS_WORKSPACE_ID"
```

## Example (Google Cloud, Anthropic managed)

```bash
# The bearer token comes from Application Default Credentials via gcloud.
curl "https://claude.googleapis.com/v1/projects/$ANTHROPIC_GOOGLE_CLOUD_PROJECT/locations/global/workspaces/$ANTHROPIC_GOOGLE_CLOUD_WORKSPACE_ID/invoke/v1/memory_stores/$MEMORY_STORE_ID/memory_versions/$MEMORY_VERSION_ID/redact" \
    -X POST \
    -H 'Content-Length: 0' \
    -H 'anthropic-version: 2026-10-21' \
    -H 'anthropic-beta: agent-memory-2026-07-22' \
    -H "Authorization: Bearer $(gcloud auth application-default print-access-token)"
```
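
The three curl examples share the same endpoint path and use different base URLs. If one script targets more than one platform, a sketch like this can select the base URL. The `platform_redact_url` helper, the platform labels (`anthropic`, `aws`, `gcp`), and the sample values are hypothetical; the URLs and environment variable names come from the examples above.

```bash
# Hypothetical helper: print the redact URL for a platform label.
# Arguments: platform (anthropic, aws, or gcp), store ID, version ID.
platform_redact_url() {
  case $1 in
    anthropic) base="https://api.anthropic.com" ;;
    aws) base="https://aws-external-anthropic.$AWS_REGION.api.aws" ;;
    gcp) base="https://claude.googleapis.com/v1/projects/$ANTHROPIC_GOOGLE_CLOUD_PROJECT/locations/global/workspaces/$ANTHROPIC_GOOGLE_CLOUD_WORKSPACE_ID/invoke" ;;
    *) echo "unknown platform: $1" >&2; return 1 ;;
  esac

  # The path after the base URL is the same in all three examples above.
  printf '%s/v1/memory_stores/%s/memory_versions/%s/redact\n' "$base" "$2" "$3"
}

# Placeholder region and IDs, for illustration only.
AWS_REGION=example-region
platform_redact_url aws memstore_example memver_example
```

Authentication still differs by platform, so pair each URL with the matching credentials and headers.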