---
title: Regenerate Organization Webhook Endpoint Signing Secret
url: https://platform.claude.com/docs/en/api/beta/organization/webhooks/regenerate_signing_secret
---

# Regenerate Organization Webhook Endpoint Signing Secret

**POST** `/v1/organizations/webhooks/{webhook_endpoint_id}/regenerate_signing_secret`

Replace an organization webhook endpoint's signing secret. The old secret stops
working immediately. The new secret is returned only in this response.

Every request must include the beta header `anthropic-beta: webhooks-2026-10-07`. A request without it returns `404`, exactly as if this API did not exist. Anthropic enables organization webhook endpoints per organization; until they are enabled for yours, requests also return `404`. Organization webhook endpoints are in beta and are not available to organizations with HIPAA readiness enabled.
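
Because a `404` has more than one possible cause, it can help to handle that status separately. The following is a minimal sketch, not an official client. The `regenerate_secret` helper is hypothetical, and the URL and headers mirror the Example section.

```bash
# Hypothetical helper: regenerate_secret WEBHOOK_ENDPOINT_ID BODY_FILE
# Writes the response body to BODY_FILE and returns 0 only on HTTP 200.
regenerate_secret() {
  # umask 077 keeps a newly created BODY_FILE private, since it holds the secret.
  http_status=$(umask 077; curl -sS -X POST -o "$2" -w '%{http_code}' \
    -H 'Content-Length: 0' \
    -H 'anthropic-version: 2026-10-21' \
    -H 'anthropic-beta: webhooks-2026-10-07' \
    -H "Authorization: Bearer $ANTHROPIC_API_KEY" \
    "https://api.anthropic.com/v1/organizations/webhooks/$1/regenerate_signing_secret") || return 1

  case "$http_status" in
    200)
      echo "rotated: new secret is in $2"
      ;;
    404)
      # The beta header is always sent above, so it is not the cause here.
      echo "404: check that webhooks are enabled for your organization" >&2
      return 1
      ;;
    *)
      echo "unexpected status $http_status: see $2" >&2
      return 1
      ;;
  esac
}
```

The body goes to a file rather than being discarded because a successful call invalidates the old secret, and this response is the only copy of the new one. Call it as `regenerate_secret "$WEBHOOK_ENDPOINT_ID" response.json`.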

## Path parameters

- `webhook_endpoint_id: string`

  ID of the webhook endpoint.

  maxLength: 2048
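
One way to apply this limit on the client side is to check the ID before building the URL. In this sketch, `regenerate_url` is a hypothetical helper, and it assumes the ID contains only URL-safe characters.

```bash
# Hypothetical helper: prints the request URL for a webhook endpoint ID.
regenerate_url() {
  id=$1
  # Reject an empty ID and any ID over the documented maxLength of 2048.
  if [ -z "$id" ] || [ "${#id}" -gt 2048 ]; then
    echo "webhook_endpoint_id must be 1 to 2048 characters" >&2
    return 1
  fi
  # Assumption: the ID is URL-safe, so it is not percent-encoded here.
  printf 'https://api.anthropic.com/v1/organizations/webhooks/%s/regenerate_signing_secret\n' "$id"
}
```

The empty check catches an unset `$WEBHOOK_ENDPOINT_ID`, which would otherwise produce a path with a missing segment.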

## Headers

- `"anthropic-version": optional string`

  The version of the Claude API you want to use.

  Read more about [versioning and our version history](https://platform.claude.com/docs/en/api/versioning?sdk=http).

- `"anthropic-beta": array of AnthropicBeta`

  This endpoint is in beta: requests must send `webhooks-2026-10-07` in this header.

  - `string`

  - `"computer-use-2024-10-22"`

  - `"computer-use-2025-01-24"`

  - `"output-128k-2025-02-19"`

  - `"mcp-client-2025-04-04"`

  - `"mcp-client-2025-11-20"`

  - `"dev-full-thinking-2025-05-14"`

  - `"interleaved-thinking-2025-05-14"`

  - `"code-execution-2025-05-22"`

  - `"context-1m-2025-08-07"`

  - `"context-management-2025-06-27"`

  - `"model-context-window-exceeded-2025-08-26"`

  - `"fast-mode-2026-02-01"`

  - `"output-300k-2026-03-24"`

  - `"user-profiles-2026-03-24"`

  - `"user-profiles-2026-08-18"`

  - `"user-profiles-2026-09-04"`

  - `"advisor-tool-2026-03-01"`

  - `"managed-agents-2026-04-01"`

  - `"dreaming-2026-04-21"`

  - `"thinking-token-count-2026-05-13"`

  - `"server-side-fallback-2026-06-01"`

  - `"server-side-fallback-2026-07-01"`

  - `"fallback-credit-2026-06-01"`

  - `"fallback-credit-2026-07-01"`

  - `"agent-memory-2026-07-22"`

  - `"mid-conversation-tool-changes-2026-07-01"`

  - `"compact-2026-01-12"`

  - `"computer-use-2025-11-24"`

  - `"mcp-tunnels-2026-06-22"`

  - `"structured-outputs-2025-11-13"`

  - `"task-budgets-2026-03-13"`

  - `"thinking-display-updates-2026-08-18"`

  - `"mid-conversation-output-config-2026-07-01"`

  - `"thinking-binding-controls-2026-08-01"`

  - `"mid-conversation-system-clear-at-2026-08-21"`

  - `"compact-2026-09-04"`

  - `"inline-tools-2026-09-15"`

  - `"mcp-client-2026-09-15"`

  - `"ce-plugins-2026-09-01"`

  - `"spend-limit-reads-2026-09-26"`

  - `"telemetry-destinations-2026-08-11"`

  - `"webhooks-2026-10-07"`

  - `"admin-user-sign-out-2026-10-08"`

  - `"message-threads-2026-08-12"`

  - `"analytics-usage-cost-2026-08-24"`

  - `"experimental-claude-tag-2026-10-21"`

  - `"admin-ip-allowlist-2026-10-22"`

  - `"ce-claude-code-managed-settings-2026-10-06"`

  - `"ce-connectors-2026-09-16"`

  - `"ce-project-tags-2026-10-09"`

  - `"efs-2026-10-01"`

  - `"google-managed-data-controls-2026-09-01"`

  - `"mcp-client-2026-11-21"`

  - `"platform-efs-attestation-2026-11-05"`

  - `"resumption-2026-10-08"`

  - `"thinking-display-titles-2026-12-01"`

  - `"user-profiles-billing-2026-10-01"`

## Returns

- `BetaOrganizationWebhookEndpointSigningSecret object`

  An organization webhook endpoint's new signing secret.

  - `signing_secret: string`

    The new signing secret. Deliveries are signed with it from now on, and no other response returns it.
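
No other response returns the secret, so it needs to be stored as soon as it arrives. This minimal sketch writes it to a private local file. The `save_signing_secret` helper and the file-based storage are hypothetical, and the `sed` extraction assumes the key and value sit on one line and the value contains no escaped quotes.

```bash
# Hypothetical helper: save_signing_secret DEST_FILE < response_body
save_signing_secret() {
  # Assumption: "signing_secret": "value" appears on one line, with no escaped quotes.
  secret=$(sed -n 's/.*"signing_secret"[[:space:]]*:[[:space:]]*"\([^"]*\)".*/\1/p')
  if [ -z "$secret" ]; then
    echo "no signing_secret in response; $1 left unchanged" >&2
    return 1
  fi
  # mktemp creates the file readable and writable by its owner only.
  tmp=$(mktemp "$1.XXXXXX") || return 1
  # Renaming within the same directory means readers never see a partial write.
  printf '%s\n' "$secret" > "$tmp" && mv "$tmp" "$1"
}
```

Reading from a saved response, as in `save_signing_secret webhook.secret < response.json`, keeps the secret recoverable if the write fails. A JSON parser such as `jq` is more robust than `sed` where it is available.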

## Errors

Like any method, this one can also return the general [HTTP errors](https://platform.claude.com/docs/en/api/errors?sdk=http).

Each code below is the value of `error.details.error_code` in the response body.

- `sandbox_egress_restricted` (HTTP status 403)

  The request came from a Claude sandbox with restricted network access, which is not allowed to make this request. Send it from outside the sandbox, or from a sandbox with unrestricted network access.
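
A script can branch on `error.details.error_code` rather than on the status alone. In this sketch, `describe_error` is a hypothetical helper, the sample body is trimmed to the documented path only, and the extraction assumes `error_code` appears once in the body.

```bash
# Hypothetical helper: reads an error body on stdin and prints a short hint.
describe_error() {
  # Assumption: the only "error_code" key is error.details.error_code.
  code=$(sed -n 's/.*"error_code"[[:space:]]*:[[:space:]]*"\([^"]*\)".*/\1/p')
  case "$code" in
    sandbox_egress_restricted)
      echo "send the request from outside the sandbox or from an unrestricted one"
      ;;
    '')
      echo "no error_code: see the general HTTP errors"
      ;;
    *)
      echo "unrecognized error_code: $code"
      ;;
  esac
}

# Illustrative body, reduced to the documented field.
echo '{"error":{"details":{"error_code":"sandbox_egress_restricted"}}}' | describe_error
```

Retrying from the same restricted sandbox will not clear this error, so the hint points at the network environment instead.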

## Example

```bash
curl "https://api.anthropic.com/v1/organizations/webhooks/$WEBHOOK_ENDPOINT_ID/regenerate_signing_secret" \
    -X POST \
    -H 'Content-Length: 0' \
    -H 'anthropic-version: 2026-10-21' \
    -H 'anthropic-beta: webhooks-2026-10-07' \
    -H "Authorization: Bearer $ANTHROPIC_API_KEY"
```

### Response (200)

```json
{
  "signing_secret": "signing_secret"
}
```