---
title: Remove a Telemetry Destination Workspace
url: https://platform.claude.com/docs/en/api/beta/organization/telemetry_destinations/workspaces/remove
---

# Remove a Telemetry Destination Workspace

**DELETE** `/v1/organizations/telemetry_destinations/{destination_id}/workspaces/{workspace_id}`

Remove one workspace from a destination's workspace list.

The effect depends on the destination's `workspaces.type`. Under `include`, the workspace's spans stop going to the destination. Under `exclude`, they start going to it. You can also remove an archived workspace.
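
As a minimal sketch of why the same removal has opposite effects, the function below models the routing rule locally without calling the API. It assumes an `include` list names the workspaces that send spans and an `exclude` list names the ones that don't. The helper `receives_spans` and the IDs `wrkspc_a` and `wrkspc_b` are hypothetical.

```bash
# Hypothetical helper: a local model of the include/exclude rule, not an API call.
# Usage: receives_spans LIST_TYPE WORKSPACE_ID [LISTED_ID...]
receives_spans() {
  list_type=$1
  workspace_id=$2
  shift 2

  # Check whether the workspace appears on the destination's list.
  listed=no
  for id in "$@"; do
    if [ "$id" = "$workspace_id" ]; then listed=yes; fi
  done

  # Assumption: include sends listed workspaces, exclude sends unlisted ones.
  case "$list_type:$listed" in
    include:yes | exclude:no) echo yes ;;
    include:no | exclude:yes) echo no ;;
    *) echo "unsupported list type: $list_type" >&2; return 1 ;;
  esac
}

# Hypothetical IDs: wrkspc_a before and after it is removed from the list.
receives_spans include wrkspc_a wrkspc_a wrkspc_b  # before: yes
receives_spans include wrkspc_a wrkspc_b           # after:  no
receives_spans exclude wrkspc_a wrkspc_a wrkspc_b  # before: no
receives_spans exclude wrkspc_a wrkspc_b           # after:  yes
```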

The API returns 404 when the workspace isn't on the list. A destination whose `workspaces.type` is `all` doesn't have a list, so the API returns 400.
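
One way a script might branch on these status codes is sketched below. The helper name `remove_workspace` and its messages are hypothetical, and it assumes `ANTHROPIC_API_KEY` is set. The API may also return 400 or 404 for reasons this page doesn't list, so the messages name only the likely cause.

```bash
# Hypothetical helper. Usage: remove_workspace DESTINATION_ID WORKSPACE_ID
remove_workspace() {
  # Discard the body and capture only the HTTP status code.
  # Without --fail, curl exits non-zero on transport errors, not on 4xx responses.
  http_code=$(curl -sS -o /dev/null -w '%{http_code}' -X DELETE \
    "https://api.anthropic.com/v1/organizations/telemetry_destinations/$1/workspaces/$2" \
    -H 'anthropic-version: 2026-10-21' \
    -H "Authorization: Bearer $ANTHROPIC_API_KEY") || return 1

  case "$http_code" in
    200) echo "removed $2" ;;
    # Assumption: 404 and 400 have the causes described on this page.
    404) echo "404: $2 is likely not on the list" >&2; return 2 ;;
    400) echo "400: $1 likely has workspaces.type set to all" >&2; return 3 ;;
    *)   echo "unexpected status $http_code" >&2; return 1 ;;
  esac
}

# Example call:
# remove_workspace "$DESTINATION_ID" "$WORKSPACE_ID"
```

Distinct return codes let a caller decide, for example, to treat a 404 as "already removed" while still failing on a 400.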

See the [OpenTelemetry export guide](https://platform.claude.com/docs/en/manage-claude/opentelemetry/api?sdk=http#choose-workspaces-for-a-destination) to learn more about choosing workspaces for a destination.

## Path parameters

- `destination_id: string`

  ID of the destination (`tdst_...`).

- `workspace_id: string`

  ID of the workspace to remove (`wrkspc_...`).
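
Because each ID type has its own prefix, a client can catch swapped or empty arguments before sending the request. The sketch below assumes the IDs always start with `tdst_` and `wrkspc_`, and checks nothing beyond that. The helper `removal_path` and the sample IDs are hypothetical.

```bash
# Hypothetical helper. Usage: removal_path DESTINATION_ID WORKSPACE_ID
removal_path() {
  # Assumption: the documented prefixes always apply.
  case "$1" in
    tdst_?*) ;;
    *) echo "destination_id should start with tdst_" >&2; return 1 ;;
  esac
  case "$2" in
    wrkspc_?*) ;;
    *) echo "workspace_id should start with wrkspc_" >&2; return 1 ;;
  esac

  printf '/v1/organizations/telemetry_destinations/%s/workspaces/%s\n' "$1" "$2"
}

# Hypothetical IDs.
removal_path tdst_example wrkspc_example
# prints /v1/organizations/telemetry_destinations/tdst_example/workspaces/wrkspc_example
```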

## Headers

- `"anthropic-version": optional string`

  The version of the Claude API you want to use.

  Read more about [versioning and the version history](https://platform.claude.com/docs/en/api/versioning?sdk=http).

- `"anthropic-beta": optional array of AnthropicBeta`

  Optional header that specifies one or more beta versions to use.

  - `string`

  - `"computer-use-2024-10-22"`

  - `"computer-use-2025-01-24"`

  - `"output-128k-2025-02-19"`

  - `"mcp-client-2025-04-04"`

  - `"mcp-client-2025-11-20"`

  - `"dev-full-thinking-2025-05-14"`

  - `"interleaved-thinking-2025-05-14"`

  - `"code-execution-2025-05-22"`

  - `"context-1m-2025-08-07"`

  - `"context-management-2025-06-27"`

  - `"model-context-window-exceeded-2025-08-26"`

  - `"fast-mode-2026-02-01"`

  - `"output-300k-2026-03-24"`

  - `"user-profiles-2026-03-24"`

  - `"user-profiles-2026-08-18"`

  - `"user-profiles-2026-09-04"`

  - `"advisor-tool-2026-03-01"`

  - `"managed-agents-2026-04-01"`

  - `"dreaming-2026-04-21"`

  - `"thinking-token-count-2026-05-13"`

  - `"server-side-fallback-2026-06-01"`

  - `"server-side-fallback-2026-07-01"`

  - `"fallback-credit-2026-06-01"`

  - `"fallback-credit-2026-07-01"`

  - `"agent-memory-2026-07-22"`

  - `"mid-conversation-tool-changes-2026-07-01"`

  - `"compact-2026-01-12"`

  - `"computer-use-2025-11-24"`

  - `"mcp-tunnels-2026-06-22"`

  - `"structured-outputs-2025-11-13"`

  - `"task-budgets-2026-03-13"`

  - `"thinking-display-updates-2026-08-18"`

  - `"mid-conversation-output-config-2026-07-01"`

  - `"thinking-binding-controls-2026-08-01"`

  - `"mid-conversation-system-clear-at-2026-08-21"`

  - `"compact-2026-09-04"`

  - `"inline-tools-2026-09-15"`

  - `"mcp-client-2026-09-15"`

  - `"ce-plugins-2026-09-01"`

  - `"spend-limit-reads-2026-09-26"`

  - `"telemetry-destinations-2026-08-11"`

  - `"webhooks-2026-10-07"`

  - `"admin-user-sign-out-2026-10-08"`

  - `"message-threads-2026-08-12"`

  - `"analytics-usage-cost-2026-08-24"`

  - `"experimental-claude-tag-2026-10-21"`

  - `"admin-ip-allowlist-2026-10-22"`

  - `"ce-claude-code-managed-settings-2026-10-06"`

  - `"ce-connectors-2026-09-16"`

  - `"ce-project-tags-2026-10-09"`

  - `"efs-2026-10-01"`

  - `"google-managed-data-controls-2026-09-01"`

  - `"mcp-client-2026-11-21"`

  - `"platform-efs-attestation-2026-11-05"`

  - `"resumption-2026-10-08"`

  - `"thinking-display-titles-2026-12-01"`

  - `"user-profiles-billing-2026-10-01"`

## Returns

- `BetaDeletedTelemetryDestinationWorkspace object`

  Confirmation that a workspace was removed from a destination's list.

  - `type: "telemetry_destination_workspace_deleted"`

  - `telemetry_destination_id: string`

    ID of the telemetry destination (`tdst_...`).

  - `workspace_id: string`

    ID of the workspace that was removed (`wrkspc_...`).
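
Since the object echoes both IDs, a caller can confirm that the response matches the request. The sketch below assumes a flat JSON object whose string values contain no escaped quotes. The helpers `json_field` and `confirm_removal` and the sample IDs are hypothetical.

```bash
# Hypothetical helper: print the string value of key $2 in the JSON text $1.
# Assumption: flat object, string values without escaped quotes.
json_field() {
  printf '%s\n' "$1" | sed -n "s/.*\"$2\": *\"\([^\"]*\)\".*/\1/p"
}

# Hypothetical helper. Usage: confirm_removal BODY DESTINATION_ID WORKSPACE_ID
# Succeeds only when the type and both IDs match.
confirm_removal() {
  [ "$(json_field "$1" type)" = "telemetry_destination_workspace_deleted" ] &&
    [ "$(json_field "$1" telemetry_destination_id)" = "$2" ] &&
    [ "$(json_field "$1" workspace_id)" = "$3" ]
}

# Sample body with hypothetical IDs.
body='{
  "telemetry_destination_id": "tdst_example",
  "type": "telemetry_destination_workspace_deleted",
  "workspace_id": "wrkspc_example"
}'

if confirm_removal "$body" tdst_example wrkspc_example; then
  echo "removal confirmed"
fi
```

The `sed` extraction keeps the sketch free of dependencies; a real JSON parser such as `jq` is the safer choice in production scripts.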

## Example

```bash
# Requires DESTINATION_ID, WORKSPACE_ID, and ANTHROPIC_API_KEY to be set.
curl "https://api.anthropic.com/v1/organizations/telemetry_destinations/$DESTINATION_ID/workspaces/$WORKSPACE_ID" \
    -X DELETE \
    -H 'anthropic-version: 2026-10-21' \
    -H "Authorization: Bearer $ANTHROPIC_API_KEY"
```

### Response (200)

```json
{
  "telemetry_destination_id": "telemetry_destination_id",
  "type": "telemetry_destination_workspace_deleted",
  "workspace_id": "workspace_id"
}
```

## Example (Claude Platform on AWS)

```bash
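# --aws-sigv4 (curl 7.75.0 or later) signs the request with the --user credentials.
# x-amz-security-token carries the session token for temporary AWS credentials.
curl "https://aws-external-anthropic.$AWS_REGION.api.aws/v1/organizations/telemetry_destinations/$DESTINATION_ID/workspaces/$WORKSPACE_ID" \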
    -X DELETE \
    -H 'anthropic-version: 2026-10-21' \
    --aws-sigv4 "aws:amz:$AWS_REGION:aws-external-anthropic" \
    --user "$AWS_ACCESS_KEY_ID:$AWS_SECRET_ACCESS_KEY" \
    -H "x-amz-security-token: $AWS_SESSION_TOKEN" \
    -H "anthropic-workspace-id: $ANTHROPIC_AWS_WORKSPACE_ID"
```

## Example (Google Cloud, Anthropic managed)

```bash
# Authenticates with an access token from Application Default Credentials.
curl "https://claude.googleapis.com/v1/projects/$ANTHROPIC_GOOGLE_CLOUD_PROJECT/locations/global/claudeOrganization/invoke/v1/organizations/telemetry_destinations/$DESTINATION_ID/workspaces/$WORKSPACE_ID" \
    -X DELETE \
    -H 'anthropic-version: 2026-10-21' \
    -H "Authorization: Bearer $(gcloud auth application-default print-access-token)"
```