---
title: Remove Federation Rule Workspace
url: https://platform.claude.com/docs/en/api/beta/organization/federation/rules/workspaces/remove
---

# Remove Federation Rule Workspace

**DELETE** `/v1/organizations/federation_rules/{federation_rule_id}/workspaces/{workspace_id}`

**Requires an OAuth access token with the `org:admin` scope**, obtained from `ant auth login --scope org:admin` or from a workload identity federation (WIF) rule. Admin API keys are not accepted. See [Manage WIF with the Admin API](https://platform.claude.com/docs/en/manage-claude/wif-admin-api?sdk=http).

Disable a federation rule for a workspace.

This operation is idempotent: it succeeds even if the rule's enablement for
the workspace was already removed. With an OAuth token, you can manage rules
whose `oauth_scope` is `workspace:developer` or `workspace:inference`. For
rules with other scopes, you may need a Console session. See [Permissions and
constraints](https://platform.claude.com/docs/en/manage-claude/wif-admin-api?sdk=http#permissions-and-constraints).
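
Because repeating the request is harmless, a client can retry it after a transient failure. The following is a minimal sketch of that pattern, with a check against the two scopes listed above. The function names and the retry count of 3 are illustrative assumptions, not part of the API.

```bash
# Hypothetical helper: succeeds only for the oauth_scope values that this page
# says an OAuth token can manage. Other scopes may need a Console session.
oauth_scope_supported() {
  case "$1" in
    workspace:developer | workspace:inference) return 0 ;;
    *) return 1 ;;
  esac
}

# Hypothetical helper: $1 is the federation rule ID, $2 is the workspace ID.
# ANTHROPIC_AUTH_TOKEN holds an org:admin OAuth access token.
remove_rule_workspace() {
  # --retry re-sends on transient errors, which is safe for an idempotent call.
  # --fail makes curl exit non-zero on an HTTP status of 400 or above.
  curl --silent --show-error --fail --retry 3 \
    -X DELETE \
    -H 'anthropic-version: 2026-10-21' \
    -H "Authorization: Bearer $ANTHROPIC_AUTH_TOKEN" \
    "https://api.anthropic.com/v1/organizations/federation_rules/$1/workspaces/$2"
}
```

Given a rule's scope in `$RULE_SCOPE` (also a placeholder), a script could run `oauth_scope_supported "$RULE_SCOPE" && remove_rule_workspace "$FEDERATION_RULE_ID" "$WORKSPACE_ID"`.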

## Path parameters

- `federation_rule_id: string`

  ID of the federation rule.

- `workspace_id: string`

  ID of the workspace for which to disable the rule.
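
Both IDs are substituted directly into the path, so an empty shell variable would produce a malformed URL. One way to guard against that is sketched here. The function name and the sample IDs are hypothetical, and the sketch assumes the IDs contain only URL-safe characters.

```bash
# Hypothetical helper: prints the request URL, or fails if either ID is empty.
# Assumption: the IDs need no percent-encoding.
rule_workspace_url() {
  if [ -z "${1:-}" ] || [ -z "${2:-}" ]; then
    echo 'usage: rule_workspace_url FEDERATION_RULE_ID WORKSPACE_ID' >&2
    return 2
  fi
  printf 'https://api.anthropic.com/v1/organizations/federation_rules/%s/workspaces/%s\n' "$1" "$2"
}

# Placeholder IDs, not real ID formats.
rule_workspace_url example_rule example_workspace
# https://api.anthropic.com/v1/organizations/federation_rules/example_rule/workspaces/example_workspace
```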

## Headers

- `"anthropic-version": optional string`

  The version of the Claude API you want to use.

  Read more about [versioning and our version history](https://platform.claude.com/docs/en/api/versioning?sdk=http).

- `"anthropic-beta": optional array of AnthropicBeta`

  Optional header to specify the beta version(s) you want to use.

  - `string`

  - `"computer-use-2024-10-22"`

  - `"computer-use-2025-01-24"`

  - `"output-128k-2025-02-19"`

  - `"mcp-client-2025-04-04"`

  - `"mcp-client-2025-11-20"`

  - `"dev-full-thinking-2025-05-14"`

  - `"interleaved-thinking-2025-05-14"`

  - `"code-execution-2025-05-22"`

  - `"context-1m-2025-08-07"`

  - `"context-management-2025-06-27"`

  - `"model-context-window-exceeded-2025-08-26"`

  - `"fast-mode-2026-02-01"`

  - `"output-300k-2026-03-24"`

  - `"user-profiles-2026-03-24"`

  - `"user-profiles-2026-08-18"`

  - `"user-profiles-2026-09-04"`

  - `"advisor-tool-2026-03-01"`

  - `"managed-agents-2026-04-01"`

  - `"dreaming-2026-04-21"`

  - `"thinking-token-count-2026-05-13"`

  - `"server-side-fallback-2026-06-01"`

  - `"server-side-fallback-2026-07-01"`

  - `"fallback-credit-2026-06-01"`

  - `"fallback-credit-2026-07-01"`

  - `"agent-memory-2026-07-22"`

  - `"mid-conversation-tool-changes-2026-07-01"`

  - `"compact-2026-01-12"`

  - `"computer-use-2025-11-24"`

  - `"mcp-tunnels-2026-06-22"`

  - `"structured-outputs-2025-11-13"`

  - `"task-budgets-2026-03-13"`

  - `"thinking-display-updates-2026-08-18"`

  - `"mid-conversation-output-config-2026-07-01"`

  - `"thinking-binding-controls-2026-08-01"`

  - `"mid-conversation-system-clear-at-2026-08-21"`

  - `"compact-2026-09-04"`

  - `"inline-tools-2026-09-15"`

  - `"mcp-client-2026-09-15"`

  - `"ce-plugins-2026-09-01"`

  - `"spend-limit-reads-2026-09-26"`

  - `"telemetry-destinations-2026-08-11"`

  - `"webhooks-2026-10-07"`

  - `"admin-user-sign-out-2026-10-08"`

  - `"message-threads-2026-08-12"`

  - `"analytics-usage-cost-2026-08-24"`

  - `"experimental-claude-tag-2026-10-21"`

  - `"admin-ip-allowlist-2026-10-22"`

  - `"ce-claude-code-managed-settings-2026-10-06"`

  - `"ce-connectors-2026-09-16"`

  - `"ce-project-tags-2026-10-09"`

  - `"efs-2026-10-01"`

  - `"google-managed-data-controls-2026-09-01"`

  - `"mcp-client-2026-11-21"`

  - `"platform-efs-attestation-2026-11-05"`

  - `"resumption-2026-10-08"`

  - `"thinking-display-titles-2026-12-01"`

  - `"user-profiles-billing-2026-10-01"`

## Returns

- `type: "federation_rule_workspace_deleted"`

  default: `federation_rule_workspace_deleted`

- `federation_rule_id: string`

  Tagged ID of the federation rule.

- `workspace_id: string`

  Tagged ID of the workspace named in the delete request. Removal is idempotent.
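
A caller can confirm that the response refers to the rule and workspace it asked about by comparing these three fields. This is a rough sketch with hypothetical function names. It assumes a flat response with unescaped string values and that the request used the same tagged IDs the response returns; a JSON parser such as `jq` would be more robust.

```bash
# Hypothetical helper: prints the string value of key $2 in JSON text $1.
# Assumption: the object is flat and its values contain no escaped quotes.
json_string() {
  printf '%s\n' "$1" |
    sed -n "s/.*\"$2\"[[:space:]]*:[[:space:]]*\"\([^\"]*\)\".*/\1/p"
}

# Hypothetical helper: $1 is the body, $2 the rule ID, $3 the workspace ID.
# Succeeds only when the type and both IDs match.
confirm_removal() {
  [ "$(json_string "$1" type)" = "federation_rule_workspace_deleted" ] &&
    [ "$(json_string "$1" federation_rule_id)" = "$2" ] &&
    [ "$(json_string "$1" workspace_id)" = "$3" ]
}
```

Since removal is idempotent, a matching response does not by itself show that the rule was enabled for the workspace before the call.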

## Errors

Any method can also return the general [HTTP errors](https://platform.claude.com/docs/en/api/errors?sdk=http).

Each code below is the value of `error.details.error_code` in the response body.

- `sandbox_egress_restricted` (HTTP status 403)

  The request came from a Claude sandbox with restricted network access, and such a sandbox is not allowed to call this endpoint. Send the request from outside the sandbox, or from a sandbox with unrestricted network access.
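
To tell this error apart from other 403 responses, a client can check the error code as well as the status. The sketch below assumes `error_code` appears once in the body as an unescaped string. The function name, the messages, and the trimmed sample body are illustrative only.

```bash
# Hypothetical helper: $1 is the HTTP status, $2 is the response body.
explain_failure() {
  # Assumption: the only "error_code" key is error.details.error_code.
  code=$(printf '%s\n' "$2" |
    sed -n 's/.*"error_code"[[:space:]]*:[[:space:]]*"\([^"]*\)".*/\1/p')
  case "$1:$code" in
    403:sandbox_egress_restricted)
      echo 'Resend from outside the restricted sandbox.' ;;
    *)
      # Fall back to the status, adding the code only when one is present.
      echo "HTTP $1${code:+ ($code)}: see the general HTTP errors." ;;
  esac
}

# Trimmed, illustrative body containing only the field documented above.
explain_failure 403 '{"error": {"details": {"error_code": "sandbox_egress_restricted"}}}'
# Resend from outside the restricted sandbox.
```

With curl, the status can be captured using `--write-out '%{http_code}'` while `--output` sends the body to a file.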

## Example

```bash
curl https://api.anthropic.com/v1/organizations/federation_rules/$FEDERATION_RULE_ID/workspaces/$WORKSPACE_ID \
    -X DELETE \
    -H 'anthropic-version: 2026-10-21' \
    -H "Authorization: Bearer $ANTHROPIC_API_KEY"
```

### Response (200)

```json
{
  "federation_rule_id": "federation_rule_id",
  "type": "federation_rule_workspace_deleted",
  "workspace_id": "workspace_id"
}
```