---
title: Remove Plugin Installation Setting
url: https://platform.claude.com/docs/en/api/beta/organization/plugins/installation_settings/remove
---

# Remove Plugin Installation Setting

**DELETE** `/v1/organizations/plugins/{plugin_id}/installation_settings/{target}`

Remove an organization-owned Plugin's own installation setting for the whole
organization or for one RBAC Group.

Removing the `organization` target returns the Plugin to its marketplace's default
installation setting and leaves the groups' settings in place. Removing a group's
setting makes the group's members fall back to the Plugin's organization-wide setting
or to the settings of their other groups.
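
Because removing the `organization` target leaves group settings in place, clearing every setting on a Plugin takes one request per target. The following is a minimal sketch of that, assuming `ANTHROPIC_API_KEY` holds a suitable Admin API key and that you already know which groups hold their own setting. The function names `remove_setting` and `reset_plugin` are hypothetical.

```bash
# Hypothetical helper: remove one target's own installation setting and print
# the response body. It does not check the HTTP status.
# Assumption: ANTHROPIC_API_KEY holds an Admin API key with write:plugins.
remove_setting() {
  local plugin_id="$1" target="$2"
  curl -sS -X DELETE -w '\n' \
    "https://api.anthropic.com/v1/organizations/plugins/${plugin_id}/installation_settings/${target}" \
    -H 'anthropic-version: 2026-10-21' \
    -H "Authorization: Bearer ${ANTHROPIC_API_KEY}"
}

# Hypothetical helper: remove the organization-wide setting, then the setting
# of each RBAC Group ID passed after the Plugin ID, one request at a time.
reset_plugin() {
  local plugin_id="$1" group_id
  shift
  remove_setting "$plugin_id" organization
  for group_id in "$@"; do
    remove_setting "$plugin_id" "$group_id"
  done
}
```

For example, `reset_plugin "$PLUGIN_ID" "$GROUP_A" "$GROUP_B"` (placeholder variables) sends three removals in sequence.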

The request returns `404` when the target holds no setting of its own or when the
Plugin is member-owned. For example, a Plugin that already inherits its marketplace's
default holds no `organization` setting.

A removal counts as one of the Plugin's installation-setting writes, so send it one at
a time with the others. If several writes for the same Plugin arrive at once, the server
handles them one after another and can answer some of them with `503` and
`x-should-retry: true` instead of applying them. In that case, wait a second or two and
send the removal again. A `404` on the retry means the setting is already gone.
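
One way to apply this retry rule is sketched below. It retries only on a `503` that carries `x-should-retry: true`, and it treats a `404` as success only on a retry. The function name `remove_with_retry`, its output messages, and the cap of five attempts are assumptions for illustration, not part of the API.

```bash
# Hypothetical helper: remove a setting, retrying when the server asks for it.
# Assumption: ANTHROPIC_API_KEY holds an Admin API key with write:plugins.
remove_with_retry() {
  local plugin_id="$1" target="$2"
  local attempt=1 max_attempts=5  # assumed cap on attempts
  local headers code
  headers=$(mktemp)

  while :; do
    # Discard the body, save the response headers, and capture the status code.
    code=$(curl -sS -o /dev/null -D "$headers" -w '%{http_code}' -X DELETE \
      "https://api.anthropic.com/v1/organizations/plugins/${plugin_id}/installation_settings/${target}" \
      -H 'anthropic-version: 2026-10-21' \
      -H "Authorization: Bearer ${ANTHROPIC_API_KEY}") || code=000

    # Retry only a 503 marked as retryable, and only while attempts remain.
    if [ "$code" = 503 ] && [ "$attempt" -lt "$max_attempts" ] &&
      grep -qi '^x-should-retry: *true' "$headers"; then
      attempt=$((attempt + 1))
      sleep 2
    else
      break
    fi
  done
  rm -f "$headers"

  if [ "$code" = 200 ]; then
    echo "removed"
  elif [ "$code" = 404 ] && [ "$attempt" -gt 1 ]; then
    echo "already gone"
  else
    echo "failed: HTTP ${code}" >&2
    return 1
  fi
}
```

A `404` on the first attempt is reported as a failure here, since it can also mean the Plugin is member-owned.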

**Accepted credentials:** an Admin API key with the `write:plugins` scope.

**Rate limit:** 60 requests per minute per organization, shared by all Plugins API requests that create, change, or delete something.
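
A limit of 60 requests per minute averages out to one request per second. As a rough sketch, assuming this script is the organization's only Plugins API writer at the time, a bulk removal can pause one second after each request. The function name `remove_paced` and its input format are hypothetical.

```bash
# Hypothetical helper: read "plugin_id target" pairs from stdin, remove each
# setting, and print the pair with its HTTP status code.
# Assumptions: ANTHROPIC_API_KEY holds an Admin API key with write:plugins,
# and no other client is sending Plugins API writes for this organization.
remove_paced() {
  local plugin_id target code
  while read -r plugin_id target; do
    code=$(curl -sS -o /dev/null -w '%{http_code}' -X DELETE \
      "https://api.anthropic.com/v1/organizations/plugins/${plugin_id}/installation_settings/${target}" \
      -H 'anthropic-version: 2026-10-21' \
      -H "Authorization: Bearer ${ANTHROPIC_API_KEY}") || code=000
    echo "${plugin_id} ${target} ${code}"
    sleep 1  # keeps this loop at or below 60 requests per minute
  done
}
```

For example, run `remove_paced < removals.txt` with a hypothetical file holding one pair per line. If other clients share the limit, use a longer pause.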

The `anthropic-beta: ce-plugins-2026-09-01` header is accepted but not required. A request without it must send the `anthropic-version` header.

The Plugins API is available to Claude Enterprise organizations only. It is not available to Claude Platform (Claude Console) organizations or to organizations with HIPAA readiness enabled.
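
The header rule can be sketched as a request that sends the beta header together with `anthropic-version`. The function name `remove_with_beta_header` is hypothetical.

```bash
# Hypothetical helper: send the removal with the beta header.
# ANTHROPIC_API_KEY holds an Admin API key with write:plugins.
remove_with_beta_header() {
  local plugin_id="$1" target="$2"
  curl -sS -X DELETE \
    "https://api.anthropic.com/v1/organizations/plugins/${plugin_id}/installation_settings/${target}" \
    -H 'anthropic-version: 2026-10-21' \
    -H 'anthropic-beta: ce-plugins-2026-09-01' \
    -H "Authorization: Bearer ${ANTHROPIC_API_KEY}"
}
```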

## Path parameters

- `plugin_id: string`

  ID of the Plugin (prefixed `plugin_`).

- `target: string`

  The target whose own setting is removed: the literal `organization` for the Plugin's organization-wide setting, or an RBAC Group's ID (prefixed `rbac_group_`) for that group's own setting. Removing the `organization` setting returns the Plugin to its marketplace's default.
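
A client can check both parameters against these prefixes before sending a request. The sketch below does only that prefix check, so it does not confirm that an ID exists. The function name `setting_path` is hypothetical.

```bash
# Hypothetical helper: check the documented prefixes, then print the request path.
setting_path() {
  local plugin_id="$1" target="$2"

  case "$plugin_id" in
    plugin_?*) ;;
    *) echo "plugin_id must start with plugin_" >&2; return 1 ;;
  esac

  case "$target" in
    organization | rbac_group_?*) ;;
    *) echo "target must be organization or start with rbac_group_" >&2; return 1 ;;
  esac

  printf '/v1/organizations/plugins/%s/installation_settings/%s\n' "$plugin_id" "$target"
}
```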

## Headers

- `"anthropic-version": optional string`

  The version of the Claude API you want to use.

  Read more about [versioning and our version history](https://platform.claude.com/docs/en/api/versioning?sdk=http).

- `"anthropic-beta": optional array of AnthropicBeta`

  Optional header to specify the beta version(s) you want to use.

  - `string`

  - `"computer-use-2024-10-22"`

  - `"computer-use-2025-01-24"`

  - `"output-128k-2025-02-19"`

  - `"mcp-client-2025-04-04"`

  - `"mcp-client-2025-11-20"`

  - `"dev-full-thinking-2025-05-14"`

  - `"interleaved-thinking-2025-05-14"`

  - `"code-execution-2025-05-22"`

  - `"context-1m-2025-08-07"`

  - `"context-management-2025-06-27"`

  - `"model-context-window-exceeded-2025-08-26"`

  - `"fast-mode-2026-02-01"`

  - `"output-300k-2026-03-24"`

  - `"user-profiles-2026-03-24"`

  - `"user-profiles-2026-08-18"`

  - `"user-profiles-2026-09-04"`

  - `"advisor-tool-2026-03-01"`

  - `"managed-agents-2026-04-01"`

  - `"dreaming-2026-04-21"`

  - `"thinking-token-count-2026-05-13"`

  - `"server-side-fallback-2026-06-01"`

  - `"server-side-fallback-2026-07-01"`

  - `"fallback-credit-2026-06-01"`

  - `"fallback-credit-2026-07-01"`

  - `"agent-memory-2026-07-22"`

  - `"mid-conversation-tool-changes-2026-07-01"`

  - `"compact-2026-01-12"`

  - `"computer-use-2025-11-24"`

  - `"mcp-tunnels-2026-06-22"`

  - `"structured-outputs-2025-11-13"`

  - `"task-budgets-2026-03-13"`

  - `"thinking-display-updates-2026-08-18"`

  - `"mid-conversation-output-config-2026-07-01"`

  - `"thinking-binding-controls-2026-08-01"`

  - `"mid-conversation-system-clear-at-2026-08-21"`

  - `"compact-2026-09-04"`

  - `"inline-tools-2026-09-15"`

  - `"mcp-client-2026-09-15"`

  - `"ce-plugins-2026-09-01"`

  - `"spend-limit-reads-2026-09-26"`

  - `"telemetry-destinations-2026-08-11"`

  - `"webhooks-2026-10-07"`

  - `"admin-user-sign-out-2026-10-08"`

  - `"message-threads-2026-08-12"`

  - `"analytics-usage-cost-2026-08-24"`

  - `"experimental-claude-tag-2026-10-21"`

  - `"admin-ip-allowlist-2026-10-22"`

  - `"ce-claude-code-managed-settings-2026-10-06"`

  - `"ce-connectors-2026-09-16"`

  - `"ce-project-tags-2026-10-09"`

  - `"efs-2026-10-01"`

  - `"google-managed-data-controls-2026-09-01"`

  - `"mcp-client-2026-11-21"`

  - `"platform-efs-attestation-2026-11-05"`

  - `"resumption-2026-10-08"`

  - `"thinking-display-titles-2026-12-01"`

  - `"user-profiles-billing-2026-10-01"`

## Returns

- `BetaDeletedPluginInstallationSetting object`

  Confirmation that one target's installation setting was removed. The object has
  no ID of its own; it names the Plugin and the target instead.

  - `type: "plugin_installation_setting_deleted"`

    Always `plugin_installation_setting_deleted`.

    default: plugin_installation_setting_deleted

  - `plugin_id: string`

    The Plugin's ID.

  - `target: BetaPluginInstallationTarget`

    The target whose setting was removed.

    - `BetaPluginTargetOrganization object`

      - `type: "organization"`

        Every member of the organization.

        default: organization

    - `BetaPluginTargetRBACGroup object`

      - `type: "rbac_group"`

        An RBAC Group.

        default: rbac_group

      - `rbac_group_id: string`

        The RBAC Group's ID.
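
The shape of `target` depends on `target.type`, and only the `rbac_group` variant carries `rbac_group_id`. A minimal sketch of branching on it follows, assuming `jq` is installed. The function name `describe_removal` and its messages are hypothetical.

```bash
# Hypothetical helper: read a successful response body from stdin and print a
# one-line summary. Assumption: jq is installed.
describe_removal() {
  jq -r '
    if .target.type == "organization" then
      "\(.plugin_id): organization setting removed"
    elif .target.type == "rbac_group" then
      "\(.plugin_id): setting removed for \(.target.rbac_group_id)"
    else
      error("unexpected target type")
    end'
}
```

Pipe the `curl` output of a successful removal into `describe_removal` to use it.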

## Errors

In addition to the errors listed here, any method can return the general [HTTP errors](https://platform.claude.com/docs/en/api/errors?sdk=http).

Each code below is the value of `error.details.error_code` in the response body.

- `sandbox_egress_restricted` (HTTP status 403)

  The request came from a Claude sandbox with restricted network access, and such sandboxes are not allowed to make this request. Send it from outside the sandbox or from a sandbox with unrestricted network access.
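
To tell this error apart from other failures, read `error.details.error_code` from the response body. The sketch below assumes `jq` is installed and that the field may be absent on general errors. The function name `explain_error` and its messages are hypothetical.

```bash
# Hypothetical helper: read an error response body from stdin and print a hint.
# Assumptions: jq is installed, and error_code may be missing on general errors.
explain_error() {
  local error_code
  error_code=$(jq -r '.error.details.error_code // empty')

  case "$error_code" in
    sandbox_egress_restricted)
      echo "send the request from outside the restricted sandbox" ;;
    "")
      echo "no error_code in the response" ;;
    *)
      echo "unhandled error_code: ${error_code}" ;;
  esac
}
```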

## Example

```bash
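# PLUGIN_ID: the Plugin's ID. TARGET: "organization" or an RBAC Group's ID.
# ANTHROPIC_API_KEY: an Admin API key with the write:plugins scope.
curl "https://api.anthropic.com/v1/organizations/plugins/$PLUGIN_ID/installation_settings/$TARGET" \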
    -X DELETE \
    -H 'anthropic-version: 2026-10-21' \
    -H "Authorization: Bearer $ANTHROPIC_API_KEY"
```

### Response (200)

```json
{
  "plugin_id": "plugin_01JyHfbRkZvD1gW7oTqXc3Ne",
  "target": {
    "type": "organization"
  },
  "type": "plugin_installation_setting_deleted"
}
```