---
title: Remove RBAC Group Member
url: https://platform.claude.com/docs/en/api/beta/organization/rbac_groups/members/remove
---

# Remove RBAC Group Member

**DELETE** `/v1/organizations/rbac_groups/{rbac_group_id}/members/{user_id}`

Remove a User from an RBAC Group. The API cannot modify the membership of groups provisioned by an identity provider (source type `"scim"`).

The RBAC Groups API is available to Claude Enterprise organizations only.

## Path parameters

- `rbac_group_id: string`

  ID of the RBAC Group.

- `user_id: string`

  ID of the User.
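
Both parameters are substituted directly into the request path. A minimal sketch of building that URL follows. The `member_url` helper is hypothetical (not part of any SDK), the IDs are the sample values from the example response on this page, and the sketch assumes IDs contain only URL-safe characters, as those samples do.

```bash
# Hypothetical helper: build the endpoint URL from the two path parameters.
# Assumption: IDs are URL-safe, so no percent-encoding is applied.
member_url() {
  rbac_group_id="${1:-}"
  user_id="${2:-}"
  # Reject empty IDs so an unset variable cannot produce a different path.
  if [ -z "$rbac_group_id" ] || [ -z "$user_id" ]; then
    echo "rbac_group_id and user_id are required" >&2
    return 1
  fi
  printf 'https://api.anthropic.com/v1/organizations/rbac_groups/%s/members/%s\n' \
    "$rbac_group_id" "$user_id"
}

member_url "rbac_group_012rppKaSVsmTo6NqRDXQXNF" "user_01WxYzAbCdEfGhJkMnPqRsTu"
```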

## Headers

- `"anthropic-version": optional string`

  The version of the Claude API you want to use.

  See [versioning and version history](https://platform.claude.com/docs/en/api/versioning?sdk=http) for details.

## Returns

- `BetaDeletedRBACGroupMember object`

  - `type: "rbac_group_member_deleted"`

    Deleted object type. For RBAC Group Members, this is always `"rbac_group_member_deleted"`.

    Default: `rbac_group_member_deleted`

  - `rbac_group_id: string`

    ID of the RBAC Group.

  - `user_id: string`

    ID of the User.
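
Because the object echoes both IDs alongside a fixed `type`, a caller can confirm that the response describes the removal it asked for. The sketch below shows one way to check this. The `json_field` and `confirms_removal` helpers are hypothetical, and the `sed` extraction assumes a flat JSON object whose string values contain no escaped quotes.

```bash
# Hypothetical helper: print the string value of key $2 in the JSON text $1.
# Assumption: flat object, no escaped quotes inside values.
json_field() {
  printf '%s' "$1" | tr -d '\n' |
    sed -n "s/.*\"$2\"[[:space:]]*:[[:space:]]*\"\([^\"]*\)\".*/\1/p"
}

# Hypothetical helper: succeed only if body $1 reports removal of user $3 from group $2.
confirms_removal() {
  [ "$(json_field "$1" type)" = "rbac_group_member_deleted" ] &&
    [ "$(json_field "$1" rbac_group_id)" = "$2" ] &&
    [ "$(json_field "$1" user_id)" = "$3" ]
}

# Sample body copied from the example response on this page.
body='{
  "rbac_group_id": "rbac_group_012rppKaSVsmTo6NqRDXQXNF",
  "type": "rbac_group_member_deleted",
  "user_id": "user_01WxYzAbCdEfGhJkMnPqRsTu"
}'

if confirms_removal "$body" "rbac_group_012rppKaSVsmTo6NqRDXQXNF" "user_01WxYzAbCdEfGhJkMnPqRsTu"; then
  echo "removal confirmed"
fi
```

The `sed` approach keeps the sketch dependency-free; a real JSON parser such as `jq` is the safer choice in production scripts.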

## Errors

Each code below is the value of `error.details.error_code` in the response body.

Like any method, this one can also return the general [HTTP errors](https://platform.claude.com/docs/en/api/errors?sdk=http).

- `rbac_group_grants_owner_access` (HTTP status 400)

  A role attached to an RBAC Group in the request grants owner access. This API does not add members to such a group (directly or through an invite), remove its members, or delete it. Make the change in the organization's admin settings in Claude.

- `rbac_group_owner_access_unconfirmed` (HTTP status 400)

  The API could not finish checking whether an RBAC Group in the request grants owner access, so it made no change. Retrying the same request will not help. Make the change in the organization's admin settings in Claude.

- `sandbox_egress_restricted` (HTTP status 403)

  The request came from a Claude sandbox with restricted network access, and such a sandbox is not allowed to make this request. Send it from outside the sandbox, or from a sandbox with unrestricted network access.
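
The two 400 codes share a status, so a script needs the error code rather than the status alone to tell failures apart. A minimal sketch of mapping each code above to its next step follows. The `next_step` helper and its messages are hypothetical, and the sample body is trimmed to the documented `error.details.error_code` path; real error bodies may carry other fields.

```bash
# Hypothetical helper: suggest a next step for the error body in $1.
# Assumption: "error_code" appears once, with an unescaped string value.
next_step() {
  code=$(printf '%s' "$1" | tr -d '\n' |
    sed -n 's/.*"error_code"[[:space:]]*:[[:space:]]*"\([^"]*\)".*/\1/p')
  case "$code" in
    rbac_group_grants_owner_access | rbac_group_owner_access_unconfirmed)
      # Both 400 codes point to the admin settings instead of the API.
      echo "use admin settings" ;;
    sandbox_egress_restricted)
      echo "resend from an unrestricted network" ;;
    *)
      # No code, or a code not listed here: treat it as a general HTTP error.
      echo "see general HTTP errors" ;;
  esac
}

# Illustrative body, trimmed to the documented path.
next_step '{"error": {"details": {"error_code": "sandbox_egress_restricted"}}}'
```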

## Example

```bash
# Set RBAC_GROUP_ID, USER_ID, and ANTHROPIC_API_KEY before running.
curl "https://api.anthropic.com/v1/organizations/rbac_groups/$RBAC_GROUP_ID/members/$USER_ID" \
    -X DELETE \
    -H 'anthropic-version: 2026-10-21' \
    -H "Authorization: Bearer $ANTHROPIC_API_KEY"
```

### Response (200)

```json
{
  "rbac_group_id": "rbac_group_012rppKaSVsmTo6NqRDXQXNF",
  "type": "rbac_group_member_deleted",
  "user_id": "user_01WxYzAbCdEfGhJkMnPqRsTu"
}
```
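
By default `curl` exits with status 0 even when the server answers 400 or 403, so a script has to inspect the HTTP status itself. The sketch below wraps the same request and fails on anything other than 200. The `remove_member` name is hypothetical; the URL and headers are taken from the example above, and `ANTHROPIC_API_KEY` is assumed to be set.

```bash
# Hypothetical wrapper: remove user $2 from group $1.
# Assumption: ANTHROPIC_API_KEY is set in the environment.
remove_member() {
  # -w appends the HTTP status on its own final line of output.
  response=$(curl -sS -X DELETE -w '\n%{http_code}' \
    "https://api.anthropic.com/v1/organizations/rbac_groups/$1/members/$2" \
    -H 'anthropic-version: 2026-10-21' \
    -H "Authorization: Bearer $ANTHROPIC_API_KEY") || return 1

  http_status=$(printf '%s\n' "$response" | tail -n 1)
  body=$(printf '%s\n' "$response" | sed '$d') # everything except the status line

  if [ "$http_status" = "200" ]; then
    printf '%s\n' "$body"
  else
    printf 'HTTP %s: %s\n' "$http_status" "$body" >&2
    return 1
  fi
}
```

Call it as `remove_member "$RBAC_GROUP_ID" "$USER_ID"`. Keeping the body on failure preserves `error.details.error_code` for logging.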