---
title: Remove Slack Channel
url: https://platform.claude.com/docs/en/api/beta/organization/claude_tag/slack_channels/delete
---

# Remove Slack Channel

**DELETE** `/v1/organizations/claude_tag/slack_channels/{id}`

Remove a Slack channel from Claude Tag. The request deletes the channel's data in two stages:

- Immediately: the channel's stored settings and its Bundle Targets.

- In the background: the channel's sessions and their transcripts, its memory, its routines, and the artifacts published from it.

None of it can be restored. The channel in Slack and its messages are unchanged.

The request is refused with 400 and `error.details.error_code` `slack_channel_enabled` while `enabled` resolves to `true` for the channel, that is, while a read with `include_inherited=true` returns `true` for it. Set `enabled` to `false` on the channel first. This check guards against removing a channel in use by mistake; it is not a way to keep Claude out. The removal deletes the channel's own `enabled: false` along with its other settings, so the channel inherits again, and Claude's next use of it can set it up anew with a new identifier.

The identifier returns 404 as soon as the request returns, so a repeated removal returns 404. A group direct message returns 400, and so does a channel that holds configuration this API does not manage.
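
The `enabled` guard can be modeled locally to show why removal does not keep Claude out. This is a minimal sketch, not the service's logic: it assumes `enabled` resolves to the channel's own value when one is stored and to the inherited value otherwise, and it ignores the other 400 and 404 cases. `resolve_enabled` and `removal_status` are hypothetical helpers.

```bash
# Assumption: the channel's own value wins; otherwise the inherited value applies.
# Hypothetical helper. $1: own value ("true", "false", or "" if none is stored).
# $2: inherited value.
resolve_enabled() {
  printf '%s\n' "${1:-$2}"
}

# Hypothetical helper: the outcome the guard alone would produce.
removal_status() {
  if [ "$(resolve_enabled "$1" "$2")" = "true" ]; then
    echo "400 slack_channel_enabled"
  else
    echo "200"
  fi
}

removal_status "" true      # prints "400 slack_channel_enabled"
removal_status false true   # prints "200"
# After removal the stored "false" is gone, so the inherited value applies again.
resolve_enabled "" true     # prints "true"
```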

## Path parameters

- `id: string`

  The channel's identifier, starting with `slch_`.
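
Because removal cannot be undone, a script might check the identifier's shape before sending the request. The sketch below tests only the documented `slch_` prefix and assumes at least one character follows it; `is_slack_channel_id` and the sample identifier are hypothetical.

```bash
# Hypothetical helper: succeeds when $1 is "slch_" plus at least one character.
# Assumption: only the prefix is checked; the rest of the format is not documented here.
is_slack_channel_id() {
  case "$1" in
    slch_?*) return 0 ;;
    *) return 1 ;;
  esac
}

# "slch_example" is a made-up identifier.
if is_slack_channel_id "slch_example"; then
  echo "looks like a channel identifier"
fi
```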

## Headers

- `"anthropic-version": optional string`

  The version of the Claude API you want to use.

  Read more in the [versioning documentation and version history](https://platform.claude.com/docs/en/api/versioning?sdk=http).

- `"anthropic-beta": optional array of AnthropicBeta`

  This endpoint is in beta: although the header is listed as optional, requests to this endpoint must send `experimental-claude-tag-2026-10-21` in it.

  - `string`

  - `"computer-use-2024-10-22"`

  - `"computer-use-2025-01-24"`

  - `"output-128k-2025-02-19"`

  - `"mcp-client-2025-04-04"`

  - `"mcp-client-2025-11-20"`

  - `"dev-full-thinking-2025-05-14"`

  - `"interleaved-thinking-2025-05-14"`

  - `"code-execution-2025-05-22"`

  - `"context-1m-2025-08-07"`

  - `"context-management-2025-06-27"`

  - `"model-context-window-exceeded-2025-08-26"`

  - `"fast-mode-2026-02-01"`

  - `"output-300k-2026-03-24"`

  - `"user-profiles-2026-03-24"`

  - `"user-profiles-2026-08-18"`

  - `"user-profiles-2026-09-04"`

  - `"advisor-tool-2026-03-01"`

  - `"managed-agents-2026-04-01"`

  - `"dreaming-2026-04-21"`

  - `"thinking-token-count-2026-05-13"`

  - `"server-side-fallback-2026-06-01"`

  - `"server-side-fallback-2026-07-01"`

  - `"fallback-credit-2026-06-01"`

  - `"fallback-credit-2026-07-01"`

  - `"agent-memory-2026-07-22"`

  - `"mid-conversation-tool-changes-2026-07-01"`

  - `"compact-2026-01-12"`

  - `"computer-use-2025-11-24"`

  - `"mcp-tunnels-2026-06-22"`

  - `"structured-outputs-2025-11-13"`

  - `"task-budgets-2026-03-13"`

  - `"thinking-display-updates-2026-08-18"`

  - `"mid-conversation-output-config-2026-07-01"`

  - `"thinking-binding-controls-2026-08-01"`

  - `"mid-conversation-system-clear-at-2026-08-21"`

  - `"compact-2026-09-04"`

  - `"inline-tools-2026-09-15"`

  - `"mcp-client-2026-09-15"`

  - `"ce-plugins-2026-09-01"`

  - `"spend-limit-reads-2026-09-26"`

  - `"telemetry-destinations-2026-08-11"`

  - `"webhooks-2026-10-07"`

  - `"admin-user-sign-out-2026-10-08"`

  - `"message-threads-2026-08-12"`

  - `"analytics-usage-cost-2026-08-24"`

  - `"experimental-claude-tag-2026-10-21"`

  - `"admin-ip-allowlist-2026-10-22"`

  - `"ce-claude-code-managed-settings-2026-10-06"`

  - `"ce-connectors-2026-09-16"`

  - `"ce-project-tags-2026-10-09"`

  - `"efs-2026-10-01"`

  - `"google-managed-data-controls-2026-09-01"`

  - `"mcp-client-2026-11-21"`

  - `"platform-efs-attestation-2026-11-05"`

  - `"resumption-2026-10-08"`

  - `"thinking-display-titles-2026-12-01"`

  - `"user-profiles-billing-2026-10-01"`
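
Since the header takes an array, a client that sends other beta values still has to include the required one. A minimal sketch, assuming multiple values are sent as one comma-separated header; `beta_header` is a hypothetical helper.

```bash
# Hypothetical helper: builds the header line with the required value first.
# Assumption: multiple beta values are joined with commas in a single header.
beta_header() {
  required='experimental-claude-tag-2026-10-21'
  value=$required
  for beta in "$@"; do
    # Skip the required value if the caller passed it too.
    [ "$beta" = "$required" ] || value="$value,$beta"
  done
  printf 'anthropic-beta: %s\n' "$value"
}

beta_header   # prints "anthropic-beta: experimental-claude-tag-2026-10-21"
```

The result can be passed to curl as `-H "$(beta_header)"`.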

## Returns

- `BetaClaudeTagDeletedSlackChannel object`

  Confirms that a Slack channel was removed from Claude Tag.

  - `type: "slack_channel_deleted"`

  - `slack_channel_id: string`

    The removed channel's identifier, starting with `slch_`.

  - `id: string`

    **Deprecated**: Use `slack_channel_id` instead, which always has the same value as `id`.

    The removed channel's identifier.
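
One way to consume this object is to confirm `type` and then read `slack_channel_id` rather than the deprecated `id`. The sketch below assumes a flat body whose string values contain no escaped quotes, so `sed` stands in for a real JSON parser; both function names and the sample identifier are hypothetical.

```bash
# Hypothetical helper: prints the string value of field $1 from JSON on stdin.
# Assumption: flat object, no escaped quotes. This is not a general JSON parser.
json_string_field() {
  sed -n "s/.*\"$1\"[[:space:]]*:[[:space:]]*\"\([^\"]*\)\".*/\1/p" | head -n 1
}

# Hypothetical helper: prints the removed identifier, or fails on any other type.
removed_channel_id() {
  object_type=$(printf '%s\n' "$1" | json_string_field type)
  [ "$object_type" = "slack_channel_deleted" ] || return 1
  printf '%s\n' "$1" | json_string_field slack_channel_id
}

# "slch_example" is a made-up identifier.
body='{"id": "slch_example", "slack_channel_id": "slch_example", "type": "slack_channel_deleted"}'
removed_channel_id "$body"   # prints "slch_example"
```

Where `jq` is available, `jq -r '.slack_channel_id'` is the more robust choice.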

## Errors

Any method can also return the general [HTTP errors](https://platform.claude.com/docs/en/api/errors?sdk=http).

Each code below is the value of `error.details.error_code` in the response body.

- `api_key_scope_missing` (HTTP status 403)

  The API key lacks the scope the request needs: `read:claude_tag` for a read, `write:claude_tag` for a change.

- `claude_tag_writes_not_enabled` (HTTP status 403)

  Changes through the Claude Tag API are not enabled for the organization.

- `compliance_configuration_restricted` (HTTP status 403)

  The organization's compliance configuration does not let Claude Tag store anything new.

- `organization_level_scoped_api_key_required` (HTTP status 403)

  The credential is not a scoped API key that is bound at the organization level.

- `slack_channel_set_up_settings_conflict` (HTTP status 409)

  The request set the channel up, and something else then changed or removed it. No part of `settings` was stored.
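
A script can branch on `error.details.error_code` to report a next step. This sketch covers the codes above plus `slack_channel_enabled` from the endpoint description; `explain_error` is a hypothetical helper, and the suggested actions are assumptions inferred from the descriptions.

```bash
# Hypothetical helper: maps an error_code to a suggested next step.
# Assumption: the messages are inferred from the descriptions on this page.
explain_error() {
  case "$1" in
    slack_channel_enabled)
      echo "set enabled to false on the channel, then retry" ;;
    api_key_scope_missing)
      # A removal is a change, so it needs the write scope.
      echo "use a key with the write:claude_tag scope" ;;
    organization_level_scoped_api_key_required)
      echo "use a scoped API key bound at the organization level" ;;
    claude_tag_writes_not_enabled|compliance_configuration_restricted)
      echo "blocked by organization configuration; retrying will not help" ;;
    slack_channel_set_up_settings_conflict)
      echo "read the channel again before retrying" ;;
    *)
      echo "see the general HTTP errors" ;;
  esac
}

explain_error api_key_scope_missing   # prints "use a key with the write:claude_tag scope"
```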

## Example

```bash
# $ID holds the channel's identifier, starting with slch_.
curl "https://api.anthropic.com/v1/organizations/claude_tag/slack_channels/$ID" \
    -X DELETE \
    -H 'anthropic-version: 2026-10-21' \
    -H 'anthropic-beta: experimental-claude-tag-2026-10-21' \
    -H "Authorization: Bearer $ANTHROPIC_API_KEY"
```
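
A repeated removal returns 404, so a script that may run twice can treat that status as "nothing left to remove". The sketch below wraps the same request and branches on the HTTP status; `remove_channel` is a hypothetical helper, and accepting 404 as success is an assumption about the caller's needs, not a rule of the API.

```bash
# Hypothetical helper: sends the DELETE for identifier $1 and reports the outcome.
remove_channel() {
  # -o /dev/null discards the body; -w prints only the HTTP status code.
  http_status=$(curl -s -o /dev/null -w '%{http_code}' \
      "https://api.anthropic.com/v1/organizations/claude_tag/slack_channels/$1" \
      -X DELETE \
      -H 'anthropic-version: 2026-10-21' \
      -H 'anthropic-beta: experimental-claude-tag-2026-10-21' \
      -H "Authorization: Bearer $ANTHROPIC_API_KEY")
  case "$http_status" in
    200) echo "removed" ;;
    # Assumption: 404 counts as success because the channel is already gone.
    404) echo "not found" ;;
    *) echo "failed with HTTP $http_status" >&2; return 1 ;;
  esac
}
```

Call it as `remove_channel "$ID"`. The helper reports "not found" separately from "removed".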

### Response (200)

```json
{
  "id": "id",
  "slack_channel_id": "slack_channel_id",
  "type": "slack_channel_deleted"
}
```