---
title: Remove User
url: https://platform.claude.com/docs/en/api/beta/organization/users/remove
---

# Remove User

**DELETE** `/v1/organizations/users/{user_id}`

Remove a member from the organization.

## Path parameters

- `user_id: string`

  ID of the User to remove.

## Headers

- `"anthropic-version": optional string`

  The version of the Claude API you want to use.

  Read more about [versioning and our version history](https://platform.claude.com/docs/en/api/versioning?sdk=http).

## Returns

- `type: "user_deleted"`

  Deleted object type.

  For Users, this is always `"user_deleted"`.

  Default: `"user_deleted"`

- `user_id: string`

  ID of the removed User.

- `id: string`

  **Deprecated**: Use `user_id` instead; `id` always has the same value.

  ID of the User.
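
Because `id` is deprecated, a client can check `type` and then read `user_id`. The following is a minimal sketch of that check; `json_string` and `removed_user_id` are hypothetical helper names, and the `sed` extraction assumes a flat response whose string values contain no escaped quotes.

```bash
# Hypothetical helper: print the string value of field $1 from JSON text $2.
# Assumption: flat object, key and value on one line, no escaped quotes.
json_string() {
  printf '%s\n' "$2" |
    sed -n "s/.*\"$1\"[[:space:]]*:[[:space:]]*\"\([^\"]*\)\".*/\1/p" |
    head -n 1
}

# Hypothetical helper: print `user_id` if the body describes a deleted User,
# otherwise return a non-zero status.
removed_user_id() {
  [ "$(json_string type "$1")" = "user_deleted" ] || return 1
  json_string user_id "$1"
}

response='{"id": "user_01WxYzAbCdEfGhJkMnPqRsTu", "type": "user_deleted", "user_id": "user_01WxYzAbCdEfGhJkMnPqRsTu"}'
removed_user_id "$response"  # prints user_01WxYzAbCdEfGhJkMnPqRsTu
```

A real JSON parser such as `jq` is the safer choice outside of a quick script.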

## Errors

Any method can also return the general [HTTP errors](https://platform.claude.com/docs/en/api/errors?sdk=http).

Each code below is the value of `error.details.error_code` in the response body.

- `cannot_remove_last_member` (HTTP status 400)

  The user is the organization's only member. Add another member before removing this one.

- `api_key_requester_unconfirmed` (HTTP status 403)

  The API could not confirm that this request came from your organization, so it refused a change to an API key.

  - If you were updating an API key, the key did not change.
  - If you were archiving a service account, it is archived, but some of its API keys are not.
  - If you were removing a user, they are still a member, but they may be signed out and some of their API keys may be turned off.

  It is safe to send the same request again. If the error continues, contact Anthropic support and give them the `request_id` from this response.

- `sandbox_egress_restricted` (HTTP status 403)

  The request came from a Claude sandbox with restricted network access, and such sandboxes are not allowed to make this request. Send it from outside the sandbox, or from a sandbox with unrestricted network access.

- `concurrent_membership_change` (HTTP status 409)

  Another change to the organization's members is in progress. Retry the request once it completes.
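
Two of these codes share HTTP status 403 but call for different responses, so a client should branch on the error code rather than the status alone. The following is a minimal sketch of that mapping; the `next_step` function and the action labels it prints are hypothetical, and the sample body is trimmed to the `error.details.error_code` path.

```bash
# Hypothetical helper: read error_code from an error body ($1) and print
# an illustrative action label (the labels are not part of the API).
next_step() {
  # Assumption: "error_code" appears once, with its value on the same line.
  code=$(printf '%s\n' "$1" |
    sed -n 's/.*"error_code"[[:space:]]*:[[:space:]]*"\([^"]*\)".*/\1/p' |
    head -n 1)

  case "$code" in
    cannot_remove_last_member)     echo "add_member_first" ;;       # 400
    api_key_requester_unconfirmed) echo "retry" ;;                  # 403
    sandbox_egress_restricted)     echo "send_outside_sandbox" ;;   # 403
    concurrent_membership_change)  echo "retry_later" ;;            # 409
    *)                             echo "see_general_http_errors" ;;
  esac
}

# Trimmed sample body: real error responses contain additional fields.
next_step '{"error": {"details": {"error_code": "concurrent_membership_change"}}}'  # prints retry_later
```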

## Example

```bash
# Set USER_ID and ANTHROPIC_API_KEY in your environment before running.
curl "https://api.anthropic.com/v1/organizations/users/$USER_ID" \
    -X DELETE \
    -H 'anthropic-version: 2026-10-21' \
    -H "Authorization: Bearer $ANTHROPIC_API_KEY"
```

### Response (200)

```json
{
  "id": "user_01WxYzAbCdEfGhJkMnPqRsTu",
  "type": "user_deleted",
  "user_id": "user_01WxYzAbCdEfGhJkMnPqRsTu"
}
```
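
The request above can be wrapped so that it is resent only for the two retryable error codes, `concurrent_membership_change` and `api_key_requester_unconfirmed`. The following is a minimal sketch; `remove_user`, `MAX_ATTEMPTS`, and `RETRY_DELAY` are hypothetical names, and the defaults (3 attempts, 2 seconds apart) are assumptions rather than API recommendations.

```bash
# Hypothetical wrapper: remove User $1, retrying only on retryable codes.
# Prints the body to stdout on success, or to stderr on failure.
remove_user() {
  local attempt=1 reply http_status body
  while :; do
    # -w appends the HTTP status code on its own final line.
    reply=$(curl -sS "https://api.anthropic.com/v1/organizations/users/$1" \
      -X DELETE \
      -H 'anthropic-version: 2026-10-21' \
      -H "Authorization: Bearer $ANTHROPIC_API_KEY" \
      -w '\n%{http_code}') || return 1
    http_status=$(printf '%s\n' "$reply" | tail -n 1)
    body=$(printf '%s\n' "$reply" | sed '$d')

    if [ "$http_status" = "200" ]; then
      printf '%s\n' "$body"
      return 0
    fi

    # Assumption: the quoted code only appears as the error_code value.
    case "$body" in
      *'"concurrent_membership_change"'* | *'"api_key_requester_unconfirmed"'*) ;;
      *) printf '%s\n' "$body" >&2; return 1 ;;
    esac

    # Assumed defaults: give up after 3 attempts, wait 2 seconds between them.
    if [ "$attempt" -ge "${MAX_ATTEMPTS:-3}" ]; then
      printf '%s\n' "$body" >&2
      return 1
    fi
    sleep "${RETRY_DELAY:-2}"
    attempt=$((attempt + 1))
  done
}
```

Call it as `remove_user "$USER_ID"`. The final error body is written to stderr, so the `request_id` is available if you need to contact support.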