---
title: Remove Workspace From Service Account
url: https://platform.claude.com/docs/en/api/beta/organization/service_accounts/workspaces/remove
---

# Remove Workspace From Service Account

**DELETE** `/v1/organizations/service_accounts/{service_account_id}/workspaces/{workspace_id}`

**Requires an OAuth access token with the `org:admin` scope**, obtained from `ant auth login --scope org:admin` or a workload identity federation (WIF) rule. Admin API keys are not accepted. See [Manage WIF with the Admin API](https://platform.claude.com/docs/en/manage-claude/wif-admin-api?sdk=http).

Remove a service account from a workspace.

This endpoint mirrors `DELETE /workspaces/{workspace_id}/service_accounts/{service_account_id}`,
addressed from the service-account side.

- Removal is idempotent: the request returns 200 even if the membership was already removed.

- Deleting the implicit default-workspace membership returns 200 but is a no-op, and the membership persists.

- Deleting an explicit default-workspace row reverts the service account to the implicit `workspace_user` membership.

- A request against an archived workspace returns 400.
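
Because removal is idempotent, a client can repeat the request after a transient failure without changing the outcome. The following is a minimal sketch of that pattern. The function name `remove_membership`, the variable name `ANTHROPIC_OAUTH_TOKEN`, and the retry count of 3 are assumptions for illustration.

```bash
# Hypothetical helper: send the DELETE and branch on the HTTP status.
# Assumption: ANTHROPIC_OAUTH_TOKEN holds an OAuth token with org:admin scope.
remove_membership() {
  local service_account_id="$1" workspace_id="$2" http_status

  # --retry repeats the request on transient errors, which is safe here
  # because removal is idempotent. The count of 3 is an arbitrary choice.
  http_status=$(curl -sS --retry 3 -o /dev/null -w '%{http_code}' -X DELETE \
    "https://api.anthropic.com/v1/organizations/service_accounts/${service_account_id}/workspaces/${workspace_id}" \
    -H 'anthropic-version: 2026-10-21' \
    -H "Authorization: Bearer ${ANTHROPIC_OAUTH_TOKEN}") || return 2

  case "$http_status" in
    200) echo "accepted (HTTP 200)" ;;
    400) echo "rejected (HTTP 400): the workspace may be archived" >&2; return 1 ;;
    *)   echo "unexpected HTTP status: $http_status" >&2; return 1 ;;
  esac
}
```

Call it as `remove_membership "$SERVICE_ACCOUNT_ID" "$WORKSPACE_ID"`. The helper reports "accepted" rather than "removed" because a 200 also covers the default-workspace cases, where an implicit membership remains.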

## Path parameters

- `service_account_id: string`

  Tagged ID (`svac_...`) of the service account to remove.

- `workspace_id: string`

  Tagged ID (`wrkspc_...`) of the workspace to remove the service account from.
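
The mirror endpoint takes the same two IDs in the opposite order, so they are easy to swap. One possible guard is to check the ID prefixes before building the URL. This sketch assumes the path parameters always carry the `svac_` and `wrkspc_` prefixes described under Returns; the function name `membership_url` and the sample IDs are hypothetical.

```bash
# Hypothetical helper: build the request URL, rejecting IDs with the wrong prefix.
# Assumption: IDs always start with svac_ and wrkspc_ respectively.
membership_url() {
  case "$1" in
    svac_*) ;;
    *) echo "expected a service account ID (svac_...), got: $1" >&2; return 1 ;;
  esac
  case "$2" in
    wrkspc_*) ;;
    *) echo "expected a workspace ID (wrkspc_...), got: $2" >&2; return 1 ;;
  esac
  printf 'https://api.anthropic.com/v1/organizations/service_accounts/%s/workspaces/%s\n' "$1" "$2"
}

# Hypothetical IDs, for illustration only.
membership_url svac_example wrkspc_example
```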

## Headers

- `"anthropic-version": optional string`

  The version of the Claude API you want to use.

  Read more in [versioning and version history](https://platform.claude.com/docs/en/api/versioning?sdk=http).

- `"anthropic-beta": optional array of AnthropicBeta`

  Optional header to specify the beta version(s) you want to use.

  - `string`

  - `"computer-use-2024-10-22"`

  - `"computer-use-2025-01-24"`

  - `"output-128k-2025-02-19"`

  - `"mcp-client-2025-04-04"`

  - `"mcp-client-2025-11-20"`

  - `"dev-full-thinking-2025-05-14"`

  - `"interleaved-thinking-2025-05-14"`

  - `"code-execution-2025-05-22"`

  - `"context-1m-2025-08-07"`

  - `"context-management-2025-06-27"`

  - `"model-context-window-exceeded-2025-08-26"`

  - `"fast-mode-2026-02-01"`

  - `"output-300k-2026-03-24"`

  - `"user-profiles-2026-03-24"`

  - `"user-profiles-2026-08-18"`

  - `"user-profiles-2026-09-04"`

  - `"advisor-tool-2026-03-01"`

  - `"managed-agents-2026-04-01"`

  - `"dreaming-2026-04-21"`

  - `"thinking-token-count-2026-05-13"`

  - `"server-side-fallback-2026-06-01"`

  - `"server-side-fallback-2026-07-01"`

  - `"fallback-credit-2026-06-01"`

  - `"fallback-credit-2026-07-01"`

  - `"agent-memory-2026-07-22"`

  - `"mid-conversation-tool-changes-2026-07-01"`

  - `"compact-2026-01-12"`

  - `"computer-use-2025-11-24"`

  - `"mcp-tunnels-2026-06-22"`

  - `"structured-outputs-2025-11-13"`

  - `"task-budgets-2026-03-13"`

  - `"thinking-display-updates-2026-08-18"`

  - `"mid-conversation-output-config-2026-07-01"`

  - `"thinking-binding-controls-2026-08-01"`

  - `"mid-conversation-system-clear-at-2026-08-21"`

  - `"compact-2026-09-04"`

  - `"inline-tools-2026-09-15"`

  - `"mcp-client-2026-09-15"`

  - `"ce-plugins-2026-09-01"`

  - `"spend-limit-reads-2026-09-26"`

  - `"telemetry-destinations-2026-08-11"`

  - `"webhooks-2026-10-07"`

  - `"admin-user-sign-out-2026-10-08"`

  - `"message-threads-2026-08-12"`

  - `"analytics-usage-cost-2026-08-24"`

  - `"experimental-claude-tag-2026-10-21"`

  - `"admin-ip-allowlist-2026-10-22"`

  - `"ce-claude-code-managed-settings-2026-10-06"`

  - `"ce-connectors-2026-09-16"`

  - `"ce-project-tags-2026-10-09"`

  - `"efs-2026-10-01"`

  - `"google-managed-data-controls-2026-09-01"`

  - `"mcp-client-2026-11-21"`

  - `"platform-efs-attestation-2026-11-05"`

  - `"resumption-2026-10-08"`

  - `"thinking-display-titles-2026-12-01"`

  - `"user-profiles-billing-2026-10-01"`
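
The `anthropic-beta` header is typed as an array, while curl sends header values as plain strings. A minimal sketch, assuming multiple values are sent as one comma-separated header: the function name `beta_header` is hypothetical, and the two values are taken from the list above only to show the format, not because this endpoint needs them.

```bash
# Hypothetical helper: join beta names into a single header line.
# Assumption: multiple betas are sent as one comma-separated value.
beta_header() {
  local IFS=,  # "$*" joins the arguments with the first character of IFS
  printf 'anthropic-beta: %s\n' "$*"
}

beta_header compact-2026-01-12 webhooks-2026-10-07
# prints: anthropic-beta: compact-2026-01-12,webhooks-2026-10-07
```

Pass the result to curl with `-H "$(beta_header compact-2026-01-12)"`.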

## Returns

- `type: "service_account_workspace_member_deleted"`

  default: `"service_account_workspace_member_deleted"`

- `service_account_id: string`

  Tagged service account ID (`svac_...`) named in the delete request. Removal is idempotent; see the endpoint description for the implicit-membership no-op.

- `workspace_id: string`

  Tagged workspace ID (`wrkspc_...`) named in the delete request.
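
Since the response echoes the IDs named in the request, a script can check that a body corresponds to the call it made. This is a rough sketch: the function names and sample IDs are hypothetical, and it uses `sed` text matching instead of a JSON parser, which assumes each key appears once with a plain string value.

```bash
# Hypothetical helper: print the string value of key $1 from JSON text $2.
# Assumption: the key appears once and its value has no escaped quotes.
string_field() {
  printf '%s\n' "$2" |
    sed -n "s/.*\"$1\"[[:space:]]*:[[:space:]]*\"\([^\"]*\)\".*/\1/p"
}

# Hypothetical helper: succeed if the body has the expected type and both IDs.
matches_request() {
  local body="$1" service_account_id="$2" workspace_id="$3"
  [ "$(string_field type "$body")" = "service_account_workspace_member_deleted" ] &&
    [ "$(string_field service_account_id "$body")" = "$service_account_id" ] &&
    [ "$(string_field workspace_id "$body")" = "$workspace_id" ]
}

# Sample body with hypothetical IDs.
body='{"service_account_id":"svac_example","type":"service_account_workspace_member_deleted","workspace_id":"wrkspc_example"}'
if matches_request "$body" svac_example wrkspc_example; then
  echo "response matches request"
fi
```

A match shows only that the request was accepted. None of the three fields distinguishes an actual removal from the implicit-membership no-op.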

## Errors

Any method can also return the general [HTTP errors](https://platform.claude.com/docs/en/api/errors?sdk=http).

Each code below is the value of `error.details.error_code` in the response body.

- `sandbox_egress_restricted` (HTTP status 403)

  The request came from a Claude sandbox with restricted network access, and such sandboxes cannot call this endpoint. Send the request from outside the sandbox or from a sandbox with unrestricted network access.
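
To tell this error apart from other 403 responses, a script can check both the status and the error code. In this minimal sketch, the function name is hypothetical, the sample body is trimmed to the `error.details.error_code` path, and `grep` text matching stands in for a JSON parser.

```bash
# Hypothetical helper: succeed if status $1 and body $2 indicate this error.
# Assumption: "error_code" appears only at error.details.error_code.
is_sandbox_egress_error() {
  [ "$1" = "403" ] &&
    printf '%s\n' "$2" |
    grep -Eq '"error_code"[[:space:]]*:[[:space:]]*"sandbox_egress_restricted"'
}

# Illustrative body; a real response may contain additional fields.
body='{"error":{"details":{"error_code":"sandbox_egress_restricted"}}}'
if is_sandbox_egress_error 403 "$body"; then
  echo "resend from outside the restricted sandbox"
fi
```

Repeating the request from the same sandbox is unlikely to help, so a caller would typically stop rather than retry on this code.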

## Example

```bash
curl https://api.anthropic.com/v1/organizations/service_accounts/$SERVICE_ACCOUNT_ID/workspaces/$WORKSPACE_ID \
    -X DELETE \
    -H 'anthropic-version: 2026-10-21' \
    -H "Authorization: Bearer $ANTHROPIC_API_KEY"
```

### Response (200)

```json
{
  "service_account_id": "service_account_id",
  "type": "service_account_workspace_member_deleted",
  "workspace_id": "workspace_id"
}
```