---
title: Replace IP Allowlist
url: https://platform.claude.com/docs/en/api/beta/organization/ip_allowlist/update
---

# Replace IP Allowlist

**POST** `/v1/organizations/ip_allowlist`

Replace the organization's IP allowlist with a new list in one atomic write. Any range the request leaves out is removed. A replace does not turn enforcement on or off.

Send the `ip_ranges_version` returned by the read your change is based on. If the list has changed since that read and the request would change it, the request returns `409` with the error code `ip_allowlist_version_mismatch`. In that case, read the list again, reapply your change to it, and send the new version.
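
A minimal sketch of that read, reapply, and resend cycle, here adding one range. It assumes that a `GET` on the same path reads the list, which this page does not confirm. The helpers `api` and `add_range` and the three-attempt limit are hypothetical.

```bash
# Hypothetical helper: call the endpoint, passing extra curl arguments through.
# ASSUMPTION: with no extra arguments (a GET), it returns the current list.
api() {
  curl -sS https://api.anthropic.com/v1/organizations/ip_allowlist \
    -H 'anthropic-version: 2026-10-21' \
    -H 'anthropic-beta: admin-ip-allowlist-2026-10-22' \
    -H "Authorization: Bearer $ANTHROPIC_API_KEY" \
    "$@"
}

# Hypothetical helper: append the range in $1, rereading on a version mismatch.
add_range() {
  for attempt in 1 2 3; do  # the limit of three attempts is arbitrary
    # Read the list and flatten the JSON to one line.
    current=$(api | tr -d ' \n')
    ranges=$(printf '%s\n' "$current" | sed -n 's/.*"ip_ranges":\[\([^]]*\)\].*/\1/p')
    version=$(printf '%s\n' "$current" | sed -n 's/.*"ip_ranges_version":"\([^"]*\)".*/\1/p')
    [ -n "$version" ] || { printf '%s\n' "$current" >&2; return 1; }

    # Send the full list (old ranges plus the new one) with the version just read.
    response=$(api -H 'Content-Type: application/json' \
      -d "{\"ip_ranges\":[${ranges:+$ranges,}\"$1\"],\"ip_ranges_version\":\"$version\"}")

    case $response in
      *'"ip_allowlist_version_mismatch"'*) continue ;;              # list changed: reread
      *'"ip_ranges":'*) printf '%s\n' "$response"; return 0 ;;      # success
      *) printf '%s\n' "$response" >&2; return 1 ;;                 # any other error
    esac
  done
  return 1
}
```

For example, `add_range 198.51.100.0/24` rebuilds the request from a fresh read on every attempt, so it keeps ranges that someone else added in the meantime. The `sed` extraction works here because ranges contain no quotes or brackets; a JSON parser is sturdier in production.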

While the list is enforced, it cannot be empty and must include the address the request comes from. The API checks only that address, so a replace can still lock out your other systems. A change normally takes effect within about 15 minutes but can take longer. Until it does, a removed range can still be accepted and an added one refused, so wait before you move traffic to a new range.
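
Because the API checks only the caller's address, it can help to test your other systems' addresses against the new list before sending it. A minimal IPv4-only sketch; the helpers `ip4_to_int` and `covered` and the sample addresses are hypothetical, and IPv6 ranges are skipped.

```bash
# Hypothetical helper: convert a dotted IPv4 address to an integer.
ip4_to_int() {
  IFS=. read -r a b c d <<EOF
$1
EOF
  echo $(( (a << 24) | (b << 16) | (c << 8) | d ))
}

# Hypothetical helper: succeed if the IPv4 address in $1 falls inside
# any of the ranges given as the remaining arguments.
covered() {
  addr=$(ip4_to_int "$1")
  shift
  for range in "$@"; do
    case $range in *:*) continue ;; esac                        # skip IPv6 ranges
    case $range in */*) bits=${range#*/} ;; *) bits=32 ;; esac  # bare address: exact match
    host_bits=$((32 - bits))
    net=$(ip4_to_int "${range%/*}")
    # Drop the host bits from both values and compare the network parts.
    if [ $((addr >> host_bits)) -eq $((net >> host_bits)) ]; then
      return 0
    fi
  done
  return 1
}

# Sample addresses stand in for your own systems.
for system in 192.0.2.10 198.51.100.7; do
  covered "$system" 192.0.2.0/24 2001:db8::/48 || echo "would be locked out: $system"
done
# prints "would be locked out: 198.51.100.7"
```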

A request cannot grow the list past 1,000 ranges, and a new range can be no broader than `/8` in IPv4 or `/32` in IPv6. One request can add and remove at most 450 ranges combined, so split a larger change across several requests.
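
One way to work within these limits is to check each new range's prefix locally and move toward the target list in steps. A minimal sketch, assuming both lists are files with one normalized range per line. The helpers `too_broad` and `next_list` are hypothetical, and spending the budget on additions first is this sketch's choice, not an API rule.

```bash
# Hypothetical helper: succeed if a range is broader than /8 (IPv4) or /32 (IPv6).
too_broad() {
  case $1 in */*) bits=${1#*/} ;; *) return 1 ;; esac  # a single address is never too broad
  case $1 in
    *:*) [ "$bits" -lt 32 ] ;;
    *)   [ "$bits" -lt 8 ] ;;
  esac
}

# Hypothetical helper: print the full list to send in the next request.
# Usage: next_list CURRENT_FILE TARGET_FILE [MAX_CHANGES]
# ASSUMPTION: each file holds one normalized range per line.
next_list() {
  awk -v budget="${3:-450}" '
    FILENAME == ARGV[1] { have[$0] = 1; cur[++nc] = $0; next }
    { want[$0] = 1; tgt[++nt] = $0 }
    END {
      # Additions first: print missing ranges while budget remains.
      for (i = 1; i <= nt; i++) {
        if (!(tgt[i] in have) && budget > 0) { print tgt[i]; budget-- }
      }
      # Then removals: drop unwanted ranges with the leftover budget, keep the rest.
      for (i = 1; i <= nc; i++) {
        if (!(cur[i] in want) && budget > 0) { budget-- } else { print cur[i] }
      }
    }' "$1" "$2"
}
```

Send each result as `ip_ranges`, use the response as the new current list and version, and repeat until it matches the target. Adding first keeps old ranges in place longer, but it can exceed 1,000 ranges on a nearly full list, which this sketch does not handle.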

An SDK can retry a request automatically, so you can receive an error even though an earlier attempt already saved the change. Wait a few seconds and read the list before you retry.
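
A minimal sketch of that check: compare a fresh read with the list you meant to save, and retry only if they differ. The helper `already_applied` is hypothetical, and it assumes you pass the intended ranges in the normalized form the API returns.

```bash
# Hypothetical helper: read an allowlist JSON body on stdin and succeed if its
# ip_ranges hold exactly the ranges given as arguments, in any order.
# ASSUMPTION: the arguments are already in the API's normalized form.
already_applied() {
  have=$({ tr -d ' \n'; echo; } \
    | sed -n 's/.*"ip_ranges":\[\([^]]*\)\].*/\1/p' \
    | tr -d '"' | tr ',' '\n' | sort)
  want=$(printf '%s\n' "$@" | sort)
  [ "$have" = "$want" ]
}

# A sample body stands in for a read made a few seconds after the error.
body='{"ip_ranges": ["192.0.2.0/24", "2001:db8::/48"], "ip_ranges_version": "sample"}'
if printf '%s' "$body" | already_applied 2001:db8::/48 192.0.2.0/24; then
  echo 'already applied, do not retry'
fi
```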

**Accepted credentials:**

- In a Claude Enterprise organization: an organization-level Admin API key with the `write:ip_allowlist` scope.

- In a Claude Console organization: an Admin API key, an OAuth access token with the `org:admin` scope, or a personal key or service account key that isn't scoped to a workspace and whose linked account has the admin role.

While the list is enforced and holds at least one range, a request from an address outside it returns `403` with the error code `ip_not_in_allowed_range`.

Every request must include the beta header `anthropic-beta: admin-ip-allowlist-2026-10-22`. A request without it, or from an organization not enabled for this beta, returns `404`. The IP Allowlist API is in beta and is available to Claude Enterprise and Claude Console organizations. It is not available to organizations managed through a cloud provider.

## Headers

- `"anthropic-version": optional string`

  The version of the Claude API you want to use.

  Read more about [versioning and our version history](https://platform.claude.com/docs/en/api/versioning?sdk=http).

- `"anthropic-beta": array of AnthropicBeta`

  This endpoint is in beta: requests must send `admin-ip-allowlist-2026-10-22` in this header.

  - `string`

  - `"computer-use-2024-10-22"`

  - `"computer-use-2025-01-24"`

  - `"output-128k-2025-02-19"`

  - `"mcp-client-2025-04-04"`

  - `"mcp-client-2025-11-20"`

  - `"dev-full-thinking-2025-05-14"`

  - `"interleaved-thinking-2025-05-14"`

  - `"code-execution-2025-05-22"`

  - `"context-1m-2025-08-07"`

  - `"context-management-2025-06-27"`

  - `"model-context-window-exceeded-2025-08-26"`

  - `"fast-mode-2026-02-01"`

  - `"output-300k-2026-03-24"`

  - `"user-profiles-2026-03-24"`

  - `"user-profiles-2026-08-18"`

  - `"user-profiles-2026-09-04"`

  - `"advisor-tool-2026-03-01"`

  - `"managed-agents-2026-04-01"`

  - `"dreaming-2026-04-21"`

  - `"thinking-token-count-2026-05-13"`

  - `"server-side-fallback-2026-06-01"`

  - `"server-side-fallback-2026-07-01"`

  - `"fallback-credit-2026-06-01"`

  - `"fallback-credit-2026-07-01"`

  - `"agent-memory-2026-07-22"`

  - `"mid-conversation-tool-changes-2026-07-01"`

  - `"compact-2026-01-12"`

  - `"computer-use-2025-11-24"`

  - `"mcp-tunnels-2026-06-22"`

  - `"structured-outputs-2025-11-13"`

  - `"task-budgets-2026-03-13"`

  - `"thinking-display-updates-2026-08-18"`

  - `"mid-conversation-output-config-2026-07-01"`

  - `"thinking-binding-controls-2026-08-01"`

  - `"mid-conversation-system-clear-at-2026-08-21"`

  - `"compact-2026-09-04"`

  - `"inline-tools-2026-09-15"`

  - `"mcp-client-2026-09-15"`

  - `"ce-plugins-2026-09-01"`

  - `"spend-limit-reads-2026-09-26"`

  - `"telemetry-destinations-2026-08-11"`

  - `"webhooks-2026-10-07"`

  - `"admin-user-sign-out-2026-10-08"`

  - `"message-threads-2026-08-12"`

  - `"analytics-usage-cost-2026-08-24"`

  - `"experimental-claude-tag-2026-10-21"`

  - `"admin-ip-allowlist-2026-10-22"`

  - `"ce-claude-code-managed-settings-2026-10-06"`

  - `"ce-connectors-2026-09-16"`

  - `"ce-project-tags-2026-10-09"`

  - `"efs-2026-10-01"`

  - `"google-managed-data-controls-2026-09-01"`

  - `"mcp-client-2026-11-21"`

  - `"platform-efs-attestation-2026-11-05"`

  - `"resumption-2026-10-08"`

  - `"thinking-display-titles-2026-12-01"`

  - `"user-profiles-billing-2026-10-01"`

## Body parameters

- `ip_ranges: array of string`

  Every range the list should hold, each an IPv4 or IPv6 range in CIDR notation or a single address. The response returns each range in a normalized form, so `10.0.0.5/24` becomes `10.0.0.0/24`.

  maxItems: 5000

- `ip_ranges_version: string`

  The `ip_ranges_version` from the read or replace this change is based on.
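
Because ranges are normalized, two differently written elements of `ip_ranges` can name the same network, which returns `ip_allowlist_duplicate_range`. A minimal IPv4-only sketch that clears the host bits locally to catch this. The helper `normalize4` is hypothetical, and writing a single address as `/32` is an assumption.

```bash
# Hypothetical helper: print an IPv4 range with its host bits cleared.
normalize4() {
  # ASSUMPTION: a single address is equivalent to a /32 range.
  case $1 in */*) bits=${1#*/} ;; *) bits=32 ;; esac
  IFS=. read -r a b c d <<EOF
${1%/*}
EOF
  host_bits=$((32 - bits))
  # Shifting right and then left by the host width zeroes the host bits.
  n=$(( (((a << 24) | (b << 16) | (c << 8) | d) >> host_bits) << host_bits ))
  echo "$(((n >> 24) & 255)).$(((n >> 16) & 255)).$(((n >> 8) & 255)).$((n & 255))/$bits"
}

# List networks that appear more than once after normalization.
for range in 10.0.0.5/24 10.0.0.0/24 192.0.2.7; do
  normalize4 "$range"
done | sort | uniq -d
# prints "10.0.0.0/24"
```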

## Returns

- `BetaIPAllowlist object`

  The organization's IP allowlist.

  - `type: "ip_allowlist"`

    default: ip_allowlist

  - `enforcement: BetaIPAllowlistEnforcement`

    Whether the list is enforced. Read-only: turn enforcement on or off in the organization's settings.

    - `BetaIPAllowlistEnforcementEnabled object`

      The organization's allowlist is enforced.

      - `type: "enabled"`

        default: enabled

      - `admin_access: BetaIPAllowlistAdminAccess`

        Whether people who manage the list may open its settings page from an address outside it, where that page is available. This does not exempt API keys.

        - `BetaIPAllowlistAdminAccessAnyAddress object`

          People who manage the list may open its settings page from any address.

          - `type: "any_address"`

            default: any_address

        - `BetaIPAllowlistAdminAccessListedAddressesOnly object`

          People who manage the list must open its settings page from a listed address.

          - `type: "listed_addresses_only"`

            default: listed_addresses_only

    - `BetaIPAllowlistEnforcementDisabled object`

      The organization's allowlist is not enforced.

      - `type: "disabled"`

        default: disabled

  - `ip_ranges: array of string`

    The allowed ranges in CIDR notation, sorted by their text.

  - `ip_ranges_version: string`

    An opaque version identifier for `ip_ranges`. Send it with your next replace so that the replace cannot overwrite a change made since this response.

## Errors

Any method can also return the general [HTTP errors](https://platform.claude.com/docs/en/api/errors?sdk=http).

Each code below is the value of `error.details.error_code` in the response body.

- `ip_allowlist_cannot_remove_last_range` (HTTP status 400)

  The list cannot be empty while it is enforced. Add a range, or turn enforcement off first.

- `ip_allowlist_duplicate_range` (HTTP status 400)

  Two elements of `ip_ranges` are the same network.

- `ip_allowlist_range_too_broad` (HTTP status 400)

  A range the request adds is broader than `/8` in IPv4 or `/32` in IPv6.

- `ip_allowlist_too_many_changes` (HTTP status 400)

  The request adds and removes more than 450 ranges in total. Make the change over several requests.

- `ip_allowlist_too_many_ranges` (HTTP status 400)

  The list would grow past its limit of 1,000 ranges.

- `ip_allowlist_would_lock_out` (HTTP status 400)

  The list is enforced, and the new list leaves out the address the request came from.

- `organization_type_not_supported` (HTTP status 400)

  The endpoint does not support the organization's type. Each endpoint's description says which organization types it supports.

- `ip_allowlist_changes_disabled` (HTTP status 403)

  Anthropic sets this organization's IP allowlist, so only Anthropic support can change it.

- `ip_not_in_allowed_range` (HTTP status 403)

  The organization's IP allowlist is enforced, and the request came from an address outside it or from an unknown address.

- `sandbox_egress_restricted` (HTTP status 403)

  The request came from a Claude sandbox with restricted network access, which is not allowed to make this request. Send it from outside the sandbox, or from a sandbox with unrestricted network access.

- `ip_allowlist_busy` (HTTP status 409)

  Other changes to the organization were in progress, so nothing was saved. Repeat the request.

- `ip_allowlist_version_mismatch` (HTTP status 409)

  The list has changed since `ip_ranges_version` was read, so nothing was saved. Read the list again, reapply your change, and send the new version.
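
The two `409` codes share a status but call for different responses, so a client is better off branching on `error.details.error_code`. A minimal sketch; the helper `next_action`, its action labels, and the grouping of codes are this sketch's own.

```bash
# Hypothetical helper: map an error code to a suggested next step.
# The printed labels are illustrative, not API values.
next_action() {
  case $1 in
    ip_allowlist_busy)              echo repeat ;;           # same request again
    ip_allowlist_version_mismatch)  echo reread ;;           # new read, new version
    ip_allowlist_too_many_changes)  echo split ;;            # several smaller requests
    ip_allowlist_changes_disabled)  echo contact-support ;;
    ip_not_in_allowed_range | sandbox_egress_restricted)
                                    echo send-from-elsewhere ;;
    ip_allowlist_cannot_remove_last_range | ip_allowlist_duplicate_range | \
    ip_allowlist_range_too_broad | ip_allowlist_too_many_ranges | \
    ip_allowlist_would_lock_out)    echo fix-ranges ;;       # edit ip_ranges first
    *)                              echo stop ;;             # unsupported type or unknown code
  esac
}

next_action ip_allowlist_busy
# prints "repeat"
```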

## Example

```bash
# -d makes curl send a POST. Use the ip_ranges_version from your own read.
curl https://api.anthropic.com/v1/organizations/ip_allowlist \
    -H 'Content-Type: application/json' \
    -H 'anthropic-version: 2026-10-21' \
    -H 'anthropic-beta: admin-ip-allowlist-2026-10-22' \
    -H "Authorization: Bearer $ANTHROPIC_API_KEY" \
    -d '{
          "ip_ranges": [
            "192.0.2.0/24",
            "2001:db8::/48"
          ],
          "ip_ranges_version": "308c1d686d21b8f5ba8ad995ce27a5c68ffb2278b0979e6446406b4fdb02a5ae"
        }'
```

### Response (200)

```json
{
  "enforcement": {
    "admin_access": {
      "type": "any_address"
    },
    "type": "enabled"
  },
  "ip_ranges": [
    "192.0.2.0/24",
    "2001:db8::/48"
  ],
  "ip_ranges_version": "308c1d686d21b8f5ba8ad995ce27a5c68ffb2278b0979e6446406b4fdb02a5ae",
  "type": "ip_allowlist"
}
```