---
title: Repositories
url: https://platform.claude.com/docs/en/api/beta/organization/claude_tag/bundles/repositories
---

# Repositories

## Get Bundle Repositories

**GET** `/v1/organizations/claude_tag/bundles/{bundle_id}/repositories`

Get the GitHub repositories, by their current names, that a Bundle grants Claude write access or read-only access to. The response omits access to a personal account's repositories and any access that Claude's GitHub App cannot currently use.

### Path parameters

- `bundle_id: string`

  The Bundle's identifier, starting with `capp_`.

### Headers

- `"anthropic-version": optional string`

  The version of the Claude API you want to use.

  Read more about [versioning and our version history](https://platform.claude.com/docs/en/api/versioning?sdk=http).

- `"anthropic-beta": optional array of AnthropicBeta`

  This endpoint is in beta: requests must send `experimental-claude-tag-2026-10-21` in this header.

  - `string`

  - `"computer-use-2024-10-22"`

  - `"computer-use-2025-01-24"`

  - `"output-128k-2025-02-19"`

  - `"mcp-client-2025-04-04"`

  - `"mcp-client-2025-11-20"`

  - `"dev-full-thinking-2025-05-14"`

  - `"interleaved-thinking-2025-05-14"`

  - `"code-execution-2025-05-22"`

  - `"context-1m-2025-08-07"`

  - `"context-management-2025-06-27"`

  - `"model-context-window-exceeded-2025-08-26"`

  - `"fast-mode-2026-02-01"`

  - `"output-300k-2026-03-24"`

  - `"user-profiles-2026-03-24"`

  - `"user-profiles-2026-08-18"`

  - `"user-profiles-2026-09-04"`

  - `"advisor-tool-2026-03-01"`

  - `"managed-agents-2026-04-01"`

  - `"dreaming-2026-04-21"`

  - `"thinking-token-count-2026-05-13"`

  - `"server-side-fallback-2026-06-01"`

  - `"server-side-fallback-2026-07-01"`

  - `"fallback-credit-2026-06-01"`

  - `"fallback-credit-2026-07-01"`

  - `"agent-memory-2026-07-22"`

  - `"mid-conversation-tool-changes-2026-07-01"`

  - `"compact-2026-01-12"`

  - `"computer-use-2025-11-24"`

  - `"mcp-tunnels-2026-06-22"`

  - `"structured-outputs-2025-11-13"`

  - `"task-budgets-2026-03-13"`

  - `"thinking-display-updates-2026-08-18"`

  - `"mid-conversation-output-config-2026-07-01"`

  - `"thinking-binding-controls-2026-08-01"`

  - `"mid-conversation-system-clear-at-2026-08-21"`

  - `"compact-2026-09-04"`

  - `"inline-tools-2026-09-15"`

  - `"mcp-client-2026-09-15"`

  - `"ce-plugins-2026-09-01"`

  - `"spend-limit-reads-2026-09-26"`

  - `"telemetry-destinations-2026-08-11"`

  - `"webhooks-2026-10-07"`

  - `"admin-user-sign-out-2026-10-08"`

  - `"message-threads-2026-08-12"`

  - `"analytics-usage-cost-2026-08-24"`

  - `"experimental-claude-tag-2026-10-21"`

  - `"admin-ip-allowlist-2026-10-22"`

  - `"ce-claude-code-managed-settings-2026-10-06"`

  - `"ce-connectors-2026-09-16"`

  - `"ce-project-tags-2026-10-09"`

  - `"efs-2026-10-01"`

  - `"google-managed-data-controls-2026-09-01"`

  - `"mcp-client-2026-11-21"`

  - `"platform-efs-attestation-2026-11-05"`

  - `"resumption-2026-10-08"`

  - `"thinking-display-titles-2026-12-01"`

  - `"user-profiles-billing-2026-10-01"`

### Returns

- `BetaClaudeTagBundleRepositories object`

  The GitHub repositories a Bundle grants Claude write access or read-only access to.

  - `type: "bundle_repositories"`

  - `bundle_id: string`

    The Bundle's identifier, starting with `capp_`.

  - `read_only_repositories: array of string`

    The repositories with read-only access, spelled and sorted like `repositories`. A repository with write access appears only in `repositories`.

  - `repositories: array of string`

    The repositories with write access. Each entry has the form `owner/repo`, or `owner/*` for every repository Claude's GitHub App reaches in that GitHub organization. On a GitHub Enterprise host, the entry is prefixed with `host/`. Each entry uses GitHub's current spelling, and the list is sorted by code point after lowercasing.
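
To compare a local list against a response, it can help to reproduce the entry forms and the sort order. This is a minimal sketch, assuming ASCII entry names so that byte order under `LC_ALL=C` matches code point order. The helpers `sort_entries` and `entry_kind` and the sample names are hypothetical and not part of the API.

```bash
# Hypothetical helper: sort entries (one per line on stdin) by code point
# after lowercasing, while keeping each entry's original spelling.
# Assumption: names are ASCII, so byte order equals code point order.
sort_entries() {
  awk '{ print tolower($0) "\t" $0 }' | LC_ALL=C sort | cut -f2
}

# Hypothetical helper: report which documented form an entry has.
entry_kind() {
  case "$1" in
    */*/\*) echo "host/owner/*" ;;
    */*/*)  echo "host/owner/repo" ;;
    */\*)   echo "owner/*" ;;
    */*)    echo "owner/repo" ;;
    *)      echo "unknown" ;;
  esac
}

printf '%s\n' 'acme/api' 'Acme/Docs' 'acme-labs/*' | sort_entries
# acme-labs/*
# acme/api
# Acme/Docs

entry_kind 'acme-labs/*'   # owner/*
```

Because `-` (U+002D) precedes `/` (U+002F), `acme-labs/*` sorts ahead of `acme/api`.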

### Errors

Any method can also return the general [HTTP errors](https://platform.claude.com/docs/en/api/errors?sdk=http).

Each code below is the value of `error.details.error_code` in the response body.

- `api_key_scope_missing` (HTTP status 403)

  The API key lacks the scope the request needs: `read:claude_tag` for a read, `write:claude_tag` for a change.

- `claude_tag_writes_not_enabled` (HTTP status 403)

  Changes through the Claude Tag API are not enabled for the organization.

- `compliance_configuration_restricted` (HTTP status 403)

  The organization's compliance configuration does not let Claude Tag store anything new.

- `organization_level_scoped_api_key_required` (HTTP status 403)

  The credential is not a scoped API key that is bound at the organization level.
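
A script can branch on these codes once it extracts `error.details.error_code` from the body. This is a rough sketch: the sample body is an assumption that shows only that path, and `error_code` and `explain_read_error` are hypothetical helpers. The `sed` match assumes the key and its value sit on one line, so a real JSON parser is the safer choice in production.

```bash
# Hypothetical helper: print the "error_code" string from JSON on stdin.
# Assumption: the key and its value appear on the same line.
error_code() {
  sed -n 's/.*"error_code"[[:space:]]*:[[:space:]]*"\([^"]*\)".*/\1/p'
}

# Hypothetical helper: suggest a next step for a failed read.
explain_read_error() {
  case "$1" in
    api_key_scope_missing)
      echo "use a key with the read:claude_tag scope" ;;
    organization_level_scoped_api_key_required)
      echo "use a scoped key bound at the organization level" ;;
    "")
      echo "no error code found; check the HTTP status" ;;
    *)
      echo "unhandled code: $1" ;;
  esac
}

# Assumed sample body; real responses may carry more fields.
body='{"error":{"details":{"error_code":"api_key_scope_missing"}}}'
explain_read_error "$(printf '%s\n' "$body" | error_code)"
# use a key with the read:claude_tag scope
```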

### Example

```bash
curl "https://api.anthropic.com/v1/organizations/claude_tag/bundles/$BUNDLE_ID/repositories" \
    -H 'anthropic-version: 2026-10-21' \
    -H 'anthropic-beta: experimental-claude-tag-2026-10-21' \
    -H "Authorization: Bearer $ANTHROPIC_API_KEY"
```

#### Response (200)

```json
{
  "bundle_id": "capp_011CZkZjLP1cWxj5EtMmdgbq",
  "read_only_repositories": [
    "acme/docs"
  ],
  "repositories": [
    "acme/api",
    "acme-labs/*"
  ],
  "type": "bundle_repositories"
}
```

## Update Bundle Repositories

**POST** `/v1/organizations/claude_tag/bundles/{bundle_id}/repositories`

Replace the GitHub repositories a Bundle grants Claude write access or read-only access to.

- A list omitted from the request is unchanged. Sending null or an empty list clears it.
- To move a repository from one list to the other, send both lists.
- Any entry the list does not already hold must be available to the organization.
- Access that a read does not return is left as it is, with one exception: adding `owner/*` removes access to any repository that Claude's GitHub App no longer reaches in that GitHub organization.
- Of two updates, the later one wins.
- Some Bundles are managed in claude.ai, and updating one of them returns 400.
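
The rules for moving, clearing, and leaving a list unchanged can be sketched as request bodies. This sketch assumes a Bundle that starts with `acme/docs` read-only and `acme/api` and `acme-labs/*` writable. The helpers `json_array` and `update_repositories` are hypothetical, and `json_array` assumes entries need no JSON escaping.

```bash
# Hypothetical helper: turn its arguments into a JSON array of strings.
# Assumption: entries contain no quotes or backslashes.
json_array() {
  local out="" entry
  for entry in "$@"; do
    out="$out${out:+,}\"$entry\""
  done
  printf '[%s]' "$out"
}

# Hypothetical wrapper around the update request; $1 is the JSON body.
update_repositories() {
  curl "https://api.anthropic.com/v1/organizations/claude_tag/bundles/$BUNDLE_ID/repositories" \
      -H 'Content-Type: application/json' \
      -H 'anthropic-version: 2026-10-21' \
      -H 'anthropic-beta: experimental-claude-tag-2026-10-21' \
      -H "Authorization: Bearer $ANTHROPIC_API_KEY" \
      -d "$1"
}

# Move acme/docs to write access: both lists are sent, each in full.
move_body=$(printf '{"repositories":%s,"read_only_repositories":%s}' \
  "$(json_array 'acme/api' 'acme/docs' 'acme-labs/*')" "$(json_array)")

# Clear the read-only list; repositories is omitted, so it stays unchanged.
clear_body='{"read_only_repositories":null}'

echo "$move_body"
# {"repositories":["acme/api","acme/docs","acme-labs/*"],"read_only_repositories":[]}

# With BUNDLE_ID and ANTHROPIC_API_KEY set:
# update_repositories "$move_body"
```

Since each list is replaced whole and the later update wins, reading the Bundle just before building the body lowers the chance of overwriting someone else's change.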

### Path parameters

- `bundle_id: string`

  The Bundle's identifier, starting with `capp_`.

### Headers

- `"anthropic-version": optional string`

  The version of the Claude API you want to use.

  Read more about [versioning and our version history](https://platform.claude.com/docs/en/api/versioning?sdk=http).

- `"anthropic-beta": optional array of AnthropicBeta`

  This endpoint is in beta: requests must send `experimental-claude-tag-2026-10-21` in this header.

  - `string`

  - `"computer-use-2024-10-22"`

  - `"computer-use-2025-01-24"`

  - `"output-128k-2025-02-19"`

  - `"mcp-client-2025-04-04"`

  - `"mcp-client-2025-11-20"`

  - `"dev-full-thinking-2025-05-14"`

  - `"interleaved-thinking-2025-05-14"`

  - `"code-execution-2025-05-22"`

  - `"context-1m-2025-08-07"`

  - `"context-management-2025-06-27"`

  - `"model-context-window-exceeded-2025-08-26"`

  - `"fast-mode-2026-02-01"`

  - `"output-300k-2026-03-24"`

  - `"user-profiles-2026-03-24"`

  - `"user-profiles-2026-08-18"`

  - `"user-profiles-2026-09-04"`

  - `"advisor-tool-2026-03-01"`

  - `"managed-agents-2026-04-01"`

  - `"dreaming-2026-04-21"`

  - `"thinking-token-count-2026-05-13"`

  - `"server-side-fallback-2026-06-01"`

  - `"server-side-fallback-2026-07-01"`

  - `"fallback-credit-2026-06-01"`

  - `"fallback-credit-2026-07-01"`

  - `"agent-memory-2026-07-22"`

  - `"mid-conversation-tool-changes-2026-07-01"`

  - `"compact-2026-01-12"`

  - `"computer-use-2025-11-24"`

  - `"mcp-tunnels-2026-06-22"`

  - `"structured-outputs-2025-11-13"`

  - `"task-budgets-2026-03-13"`

  - `"thinking-display-updates-2026-08-18"`

  - `"mid-conversation-output-config-2026-07-01"`

  - `"thinking-binding-controls-2026-08-01"`

  - `"mid-conversation-system-clear-at-2026-08-21"`

  - `"compact-2026-09-04"`

  - `"inline-tools-2026-09-15"`

  - `"mcp-client-2026-09-15"`

  - `"ce-plugins-2026-09-01"`

  - `"spend-limit-reads-2026-09-26"`

  - `"telemetry-destinations-2026-08-11"`

  - `"webhooks-2026-10-07"`

  - `"admin-user-sign-out-2026-10-08"`

  - `"message-threads-2026-08-12"`

  - `"analytics-usage-cost-2026-08-24"`

  - `"experimental-claude-tag-2026-10-21"`

  - `"admin-ip-allowlist-2026-10-22"`

  - `"ce-claude-code-managed-settings-2026-10-06"`

  - `"ce-connectors-2026-09-16"`

  - `"ce-project-tags-2026-10-09"`

  - `"efs-2026-10-01"`

  - `"google-managed-data-controls-2026-09-01"`

  - `"mcp-client-2026-11-21"`

  - `"platform-efs-attestation-2026-11-05"`

  - `"resumption-2026-10-08"`

  - `"thinking-display-titles-2026-12-01"`

  - `"user-profiles-billing-2026-10-01"`

### Body parameters

- `read_only_repositories: optional array of string or null`

  The complete list of repositories with read-only access. Each entry the update adds must have the form `owner/repo`. Order and letter case are ignored. When the update adds an entry, the list can hold at most 1,000 distinct entries. Null or an empty list clears it.

- `repositories: optional array of string or null`

  The complete list of repositories with write access, in the forms a read returns. Order and letter case are ignored. When the update adds an entry, the list can hold at most 1,000 distinct entries. Null or an empty list clears it.
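
A client could check a proposed `read_only_repositories` list against these rules before sending it. This is a minimal sketch built around a hypothetical helper, `check_read_only_update`. It assumes a strict reading of `owner/repo` (exactly one slash and no wildcard), and it cannot tell whether an entry is available to the organization, so the API remains the final check.

```bash
# Hypothetical helper. $1 = current entries, $2 = proposed entries,
# each newline-separated. Prints "ok" or a reason and returns 1.
check_read_only_update() {
  local current="$1" proposed="$2" entry added=0 count
  while IFS= read -r entry; do
    [ -n "$entry" ] || continue
    # Letter case is ignored, so an entry already held is not an addition.
    if printf '%s\n' "$current" | grep -qixF -- "$entry"; then
      continue
    fi
    added=1
    # Assumption: an added entry has exactly one slash and no wildcard.
    case "$entry" in
      */*/*|*/\*|/*|*/) echo "bad form: $entry"; return 1 ;;
      */*) ;;
      *) echo "bad form: $entry"; return 1 ;;
    esac
  done <<EOF
$proposed
EOF
  # The 1,000-entry limit applies only when the update adds an entry.
  if [ "$added" -eq 1 ]; then
    count=$(printf '%s\n' "$proposed" | tr '[:upper:]' '[:lower:]' \
      | LC_ALL=C sort -u | grep -c .)
    if [ "$count" -gt 1000 ]; then
      echo "too many entries: $count"
      return 1
    fi
  fi
  echo "ok"
}

check_read_only_update 'acme/docs' 'ACME/docs'             # ok
check_read_only_update 'acme/docs' 'acme-labs/*' || true   # bad form: acme-labs/*
```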

### Returns

- `BetaClaudeTagBundleRepositories object`

  The GitHub repositories a Bundle grants Claude write access or read-only access to.

  - `type: "bundle_repositories"`

  - `bundle_id: string`

    The Bundle's identifier, starting with `capp_`.

  - `read_only_repositories: array of string`

    The repositories with read-only access, spelled and sorted like `repositories`. A repository with write access appears only in `repositories`.

  - `repositories: array of string`

    The repositories with write access. Each entry has the form `owner/repo`, or `owner/*` for every repository Claude's GitHub App reaches in that GitHub organization. On a GitHub Enterprise host, the entry is prefixed with `host/`. Each entry uses GitHub's current spelling, and the list is sorted by code point after lowercasing.

### Errors

Any method can also return the general [HTTP errors](https://platform.claude.com/docs/en/api/errors?sdk=http).

Each code below is the value of `error.details.error_code` in the response body.

- `bundle_attachment_not_supported` (HTTP status 400)

  The Bundle has an attachment this API does not support editing, so the Bundle can be changed only in claude.ai.

- `bundle_on_call` (HTTP status 400)

  This Bundle is managed in claude.ai and can't be changed through the API.

- `cmek_not_ruled_out` (HTTP status 400)

  The request is not supported for an organization that may use customer-managed encryption keys.

- `cmek_operation_unsupported` (HTTP status 400)

  The request is not supported for an organization that uses customer-managed encryption keys.

- `repository_limit_exceeded` (HTTP status 400)

  The update adds an entry, and the request or the Bundle would hold more entries than the limit allows.

- `repository_not_available` (HTTP status 400)

  An added entry does not name anything available to the organization.

- `repository_read_only` (HTTP status 400)

  An entry added to `repositories` would raise read-only access that the Bundle grants to write access, and the request omits `read_only_repositories`.

- `repository_renamed` (HTTP status 400)

  An added entry is a former name of a repository that is available to the organization.

- `repository_writable` (HTTP status 400)

  An entry added to `read_only_repositories` names a repository that the Bundle grants write access to, and the request omits `repositories`.

- `api_key_scope_missing` (HTTP status 403)

  The API key lacks the scope the request needs: `read:claude_tag` for a read, `write:claude_tag` for a change.

- `claude_tag_writes_not_enabled` (HTTP status 403)

  Changes through the Claude Tag API are not enabled for the organization.

- `compliance_configuration_restricted` (HTTP status 403)

  The organization's compliance configuration does not let Claude Tag store anything new.

- `organization_level_scoped_api_key_required` (HTTP status 403)

  The credential is not a scoped API key that is bound at the organization level.

- `remote_sessions_not_enabled` (HTTP status 403)

  Remote sessions are not enabled for the organization.

- `slack_channel_set_up_settings_conflict` (HTTP status 409)

  The request set the channel up, and something else then changed the channel or removed it. Nothing of `settings` was stored.
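
The `repository_read_only` and `repository_writable` errors both arise when an added entry overlaps the other list and the request omits that list. A client could look for the overlap first, as in this sketch. The helpers `covers` and `must_send_both` are hypothetical. An `owner/*` entry stands for every repository Claude's GitHub App reaches in that GitHub organization, so the sketch treats it as overlapping entries under that owner.

```bash
# Hypothetical helper: succeed if entry $1 covers entry $2, ignoring case.
covers() {
  local e r
  e=$(printf '%s' "$1" | tr '[:upper:]' '[:lower:]')
  r=$(printf '%s' "$2" | tr '[:upper:]' '[:lower:]')
  case "$e" in
    # owner/* is every repository Claude's GitHub App reaches in that organization.
    */\*) case "$r" in "${e%?}"*) return 0 ;; esac ;;
    "$r") return 0 ;;
  esac
  return 1
}

# Hypothetical helper: $1 is the added entry, and the remaining arguments
# are the entries in the other list. Succeeds if they overlap.
must_send_both() {
  local added="$1" other
  shift
  for other in "$@"; do
    if covers "$added" "$other" || covers "$other" "$added"; then
      return 0
    fi
  done
  return 1
}

# Adding acme/docs to repositories while it is currently read-only.
if must_send_both 'acme/docs' 'acme/docs'; then
  echo "send both lists"   # send both lists
fi
```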

### Example

```bash
curl "https://api.anthropic.com/v1/organizations/claude_tag/bundles/$BUNDLE_ID/repositories" \
    -H 'Content-Type: application/json' \
    -H 'anthropic-version: 2026-10-21' \
    -H 'anthropic-beta: experimental-claude-tag-2026-10-21' \
    -H "Authorization: Bearer $ANTHROPIC_API_KEY" \
    -d '{
          "read_only_repositories": [
            "acme/docs"
          ],
          "repositories": [
            "acme/api",
            "acme-labs/*"
          ]
        }'
```

#### Response (200)

```json
{
  "bundle_id": "capp_011CZkZjLP1cWxj5EtMmdgbq",
  "read_only_repositories": [
    "acme/docs"
  ],
  "repositories": [
    "acme/api",
    "acme-labs/*"
  ],
  "type": "bundle_repositories"
}
```

## Domain types

### Beta Claude Tag Bundle Repositories

- `BetaClaudeTagBundleRepositories object`

  The GitHub repositories a Bundle grants Claude write access or read-only access to.

  - `type: "bundle_repositories"`

  - `bundle_id: string`

    The Bundle's identifier, starting with `capp_`.

  - `read_only_repositories: array of string`

    The repositories with read-only access, spelled and sorted like `repositories`. A repository with write access appears only in `repositories`.

  - `repositories: array of string`

    The repositories with write access. Each entry has the form `owner/repo`, or `owner/*` for every repository Claude's GitHub App reaches in that GitHub organization. On a GitHub Enterprise host, the entry is prefixed with `host/`. Each entry uses GitHub's current spelling, and the list is sorted by code point after lowercasing.