---
title: Requesters
url: https://platform.claude.com/docs/en/api/beta/organization/connector_requests/requesters
---

# Requesters

## List Connector Request Requesters

**GET** `/v1/organizations/connector_requests/{directory_connector_id}/requesters`

List the members who asked for one directory connector, one entry per request, newest
first.

A member who asked again after a decision appears once per request. Only requests from
current members are listed. All entries answered by the same decision share that
decision's `resolution_id`, so filter by `resolution_ids[]` to list the members a given
decision answered. Returns `404` when no current member of the organization has asked
for the connector.
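
A minimal sketch of the `resolution_ids[]` filter, assuming `ANTHROPIC_API_KEY` holds an accepted credential. The function name `list_requesters_for_resolution` is hypothetical; the URL and headers are the ones this page documents.

```bash
# Hypothetical helper: list the requests that one decision answered.
# Usage: list_requesters_for_resolution <directory_connector_id> <resolution_id>
list_requesters_for_resolution() {
  local connector_id="$1" resolution_id="$2"
  # --get sends the --data-urlencode pair as a query string on a GET request.
  curl --silent --show-error --get \
    "https://api.anthropic.com/v1/organizations/connector_requests/${connector_id}/requesters" \
    --data-urlencode "resolution_ids[]=${resolution_id}" \
    -H 'anthropic-version: 2026-10-21' \
    -H 'anthropic-beta: ce-connectors-2026-09-16' \
    -H "Authorization: Bearer $ANTHROPIC_API_KEY"
}
```

Call it as `list_requesters_for_resolution "$DIRECTORY_CONNECTOR_ID" "$RESOLUTION_ID"` (both variable names are placeholders). It fetches only the first page of results.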

**Accepted credentials:** an Admin API key with the `read:connectors` or `read:org_audit` scope, or a Compliance Access Key with the `read:compliance_org_data` scope. The `read:compliance_org_data` scope is accepted only while the Compliance API is enabled.

Every request must include the beta header `anthropic-beta: ce-connectors-2026-09-16`. A request without it returns `404`, exactly as if the endpoint did not exist. The Connectors API is in beta and is available to Claude Enterprise organizations only. It is not available to Claude Platform (Claude Console) organizations, or to organizations with HIPAA readiness enabled.
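
Because a missing beta header produces a `404` rather than a more specific error, one option is to attach the required headers in a single place. A minimal sketch, where the wrapper name `connectors_api_get` is hypothetical and the key is assumed to be in `ANTHROPIC_API_KEY`:

```bash
# Hypothetical wrapper: GET a Connectors API path with the required headers.
# Usage: connectors_api_get <path> [extra curl arguments...]
connectors_api_get() {
  local path="$1"
  shift
  # The :? expansion aborts before any request is sent if the key is unset or empty.
  curl --silent --show-error --get "https://api.anthropic.com${path}" \
    -H 'anthropic-version: 2026-10-21' \
    -H 'anthropic-beta: ce-connectors-2026-09-16' \
    -H "Authorization: Bearer ${ANTHROPIC_API_KEY:?set ANTHROPIC_API_KEY first}" \
    "$@"
}
```

With the header always present, a missing header can be ruled out as the cause of a `404`.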

### Path parameters

- `directory_connector_id: string`

  ID of the connector's listing in the connector directory (prefixed `mcpd_`), the same ID as `directory_connector.id` on Connector Requests and Connector Request Blocks.

### Query parameters

- `"actor_ids[]": optional array of string`

  Return only requests from these members (user IDs, prefixed `user_`); at most 100.

- `limit: optional number`

  Page size; default 20, max 100.

  default: 20, minimum: 1, maximum: 100

- `organization_id: optional string`

  The organization to read, given as its UUID or its `org_`-prefixed ID. A value in neither form returns a 400.

  A `read:compliance_org_data` or `read:org_audit` key created for all of a parent organization's linked organizations may pass a child organization of that parent, which is then read instead of the organization the key was created in. An organization that is not a child of the key's parent, or where the Connectors API is not available, returns a 404.

  Any other key may pass only its own organization's ID; another organization returns a 404. A key with no organization of its own must always pass `organization_id`.

- `page: optional string`

  Opaque cursor from a previous response's `next_page`.

- `"resolution_ids[]": optional array of string`

  Return only the requests answered by these decisions (`resolution_id` values, prefixed `rsln_`); at most 100.

- `"status[]": optional array of BetaConnectorRequestStatus`

  Return only requests with these statuses. Omit to include all statuses.

  - `"approved"`

  - `"denied"`

  - `"pending"`
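
The query parameters above can be combined as in this sketch, which asks for pending requests from a set of members. It assumes that array parameters are sent by repeating the `name[]=value` pair once per value. The function name `list_pending_for_actors` and the `ORGANIZATION_ID` variable are hypothetical.

```bash
# Hypothetical helper: pending requests from specific members.
# Usage: list_pending_for_actors <directory_connector_id> <user_id>...
list_pending_for_actors() {
  local connector_id="$1" actor_id
  shift
  # actor_ids[] accepts at most 100 values.
  if (( $# > 100 )); then
    echo "at most 100 actor IDs per request" >&2
    return 1
  fi

  local args=(--data-urlencode 'status[]=pending' --data-urlencode 'limit=100')
  # Assumption: arrays are encoded by repeating the parameter.
  for actor_id in "$@"; do
    args+=(--data-urlencode "actor_ids[]=${actor_id}")
  done
  # Send organization_id only when the hypothetical variable is set.
  if [[ -n "${ORGANIZATION_ID:-}" ]]; then
    args+=(--data-urlencode "organization_id=${ORGANIZATION_ID}")
  fi

  curl --silent --show-error --get \
    "https://api.anthropic.com/v1/organizations/connector_requests/${connector_id}/requesters" \
    "${args[@]}" \
    -H 'anthropic-version: 2026-10-21' \
    -H 'anthropic-beta: ce-connectors-2026-09-16' \
    -H "Authorization: Bearer $ANTHROPIC_API_KEY"
}
```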

### Headers

- `"anthropic-beta": array of AnthropicBeta`

  This endpoint is in beta: requests must send `ce-connectors-2026-09-16` in this header.

  - `string`

  - `"computer-use-2024-10-22"`

  - `"computer-use-2025-01-24"`

  - `"output-128k-2025-02-19"`

  - `"mcp-client-2025-04-04"`

  - `"mcp-client-2025-11-20"`

  - `"dev-full-thinking-2025-05-14"`

  - `"interleaved-thinking-2025-05-14"`

  - `"code-execution-2025-05-22"`

  - `"context-1m-2025-08-07"`

  - `"context-management-2025-06-27"`

  - `"model-context-window-exceeded-2025-08-26"`

  - `"fast-mode-2026-02-01"`

  - `"output-300k-2026-03-24"`

  - `"user-profiles-2026-03-24"`

  - `"user-profiles-2026-08-18"`

  - `"user-profiles-2026-09-04"`

  - `"advisor-tool-2026-03-01"`

  - `"managed-agents-2026-04-01"`

  - `"dreaming-2026-04-21"`

  - `"thinking-token-count-2026-05-13"`

  - `"server-side-fallback-2026-06-01"`

  - `"server-side-fallback-2026-07-01"`

  - `"fallback-credit-2026-06-01"`

  - `"fallback-credit-2026-07-01"`

  - `"agent-memory-2026-07-22"`

  - `"mid-conversation-tool-changes-2026-07-01"`

  - `"compact-2026-01-12"`

  - `"computer-use-2025-11-24"`

  - `"mcp-tunnels-2026-06-22"`

  - `"structured-outputs-2025-11-13"`

  - `"task-budgets-2026-03-13"`

  - `"thinking-display-updates-2026-08-18"`

  - `"mid-conversation-output-config-2026-07-01"`

  - `"thinking-binding-controls-2026-08-01"`

  - `"mid-conversation-system-clear-at-2026-08-21"`

  - `"compact-2026-09-04"`

  - `"inline-tools-2026-09-15"`

  - `"mcp-client-2026-09-15"`

  - `"ce-plugins-2026-09-01"`

  - `"spend-limit-reads-2026-09-26"`

  - `"telemetry-destinations-2026-08-11"`

  - `"webhooks-2026-10-07"`

  - `"admin-user-sign-out-2026-10-08"`

  - `"message-threads-2026-08-12"`

  - `"analytics-usage-cost-2026-08-24"`

  - `"experimental-claude-tag-2026-10-21"`

  - `"admin-ip-allowlist-2026-10-22"`

  - `"ce-claude-code-managed-settings-2026-10-06"`

  - `"ce-connectors-2026-09-16"`

  - `"ce-project-tags-2026-10-09"`

  - `"efs-2026-10-01"`

  - `"google-managed-data-controls-2026-09-01"`

  - `"mcp-client-2026-11-21"`

  - `"platform-efs-attestation-2026-11-05"`

  - `"resumption-2026-10-08"`

  - `"thinking-display-titles-2026-12-01"`

  - `"user-profiles-billing-2026-10-01"`

### Returns

- `data: array of BetaConnectorRequestRequester`

  - `type: "connector_request_requester"`

    Object type. Always `connector_request_requester`.

    default: connector_request_requester

  - `actor: BetaConnectorUserActor or BetaConnectorAPIActor`

    The member who asked, as a `user_actor`.

    - `BetaConnectorUserActor object`

      A member of the organization, by identity only: their user ID, name and
      email address.

      - `type: "user_actor"`

        Actor type. Always `user_actor`.

        default: user_actor

      - `email_address: string or null`

        The member's email address; null if the account was deleted.

      - `name: string or null`

        The member's full name; null if not set or the account was deleted.

      - `user_id: string`

        Tagged ID of the user (`user_` prefix).

    - `BetaConnectorAPIActor object`

      The Admin API key that acted, identified by its ID.

      - `type: "api_actor"`

        Actor type. Always `api_actor`.

        default: api_actor

      - `api_key_id: string`

        Tagged ID of the API key (`apikey_` prefix).

  - `created_at: string`

    RFC 3339 datetime string: when the member asked.

    format: date-time

  - `directory_connector_id: string`

    The Connector Request this entry belongs to: the directory connector's ID (prefixed `mcpd_`).

  - `resolution_id: string or null`

    Identifies the decision that answered this request (prefixed `rsln_`). Same meaning as a Connector Request's `resolution_id`, and null in the same cases.

  - `resolved_at: string or null`

    RFC 3339 datetime string: when this request was decided; null while `pending`.

    format: date-time

  - `resolved_by: BetaConnectorRequestResolvedBy or null`

    Who decided this request. Same meaning as a Connector Request's `resolved_by`, and null in the same cases.

    - `BetaConnectorUserActor object`

      A member of the organization, by identity only: their user ID, name and
      email address.

    - `BetaConnectorAPIActor object`

      The Admin API key that acted, identified by its ID.

  - `status: BetaConnectorRequestStatus`

    `pending` until this request is decided, then `approved` or `denied`.

    - `"approved"`

    - `"denied"`

    - `"pending"`

- `next_page: string or null`

  Token to pass as `page` in the next request to retrieve the next page of data.
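
A minimal pagination sketch that feeds each `next_page` back in as `page`. It assumes `jq` is installed and that `next_page` is null on the last page; the function name `list_all_requesters` is hypothetical.

```bash
# Hypothetical helper: print every requester entry, one JSON object per line.
# Usage: list_all_requesters <directory_connector_id>
list_all_requesters() {
  local connector_id="$1" page="" body
  local -a args
  while :; do
    args=(--data-urlencode 'limit=100')
    # The first request has no cursor; later requests reuse the previous next_page.
    if [[ -n "$page" ]]; then
      args+=(--data-urlencode "page=${page}")
    fi

    # --fail makes curl exit nonzero on HTTP errors, which ends the loop.
    body=$(curl --silent --show-error --fail --get \
      "https://api.anthropic.com/v1/organizations/connector_requests/${connector_id}/requesters" \
      "${args[@]}" \
      -H 'anthropic-version: 2026-10-21' \
      -H 'anthropic-beta: ce-connectors-2026-09-16' \
      -H "Authorization: Bearer $ANTHROPIC_API_KEY") || return 1

    jq -c '.data[]' <<<"$body"

    # Assumption: a null next_page marks the last page.
    page=$(jq -r '.next_page // empty' <<<"$body")
    [[ -n "$page" ]] || break
  done
}
```

The cursor is opaque, so the loop passes it through unchanged apart from URL encoding.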

### Errors

Any method can also return the general [HTTP errors](https://platform.claude.com/docs/en/api/errors?sdk=http).

Each code below is the value of `error.details.error_code` in the response body.

- `too_many_connector_requests` (HTTP status 400)

  There are more connector requests than this endpoint can read in one call; retrying the same call will not help. The error message names the filter, if any, that narrows the call.
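
One way a client might separate this non-retryable error from other failures is sketched here. It assumes `jq` is installed and that the message is at `error.message`; the function name `fetch_requesters` and its exit codes are hypothetical.

```bash
# Hypothetical helper. Exit codes (illustrative):
#   0 success, 1 other failure, 2 too_many_connector_requests (do not retry).
fetch_requesters() {
  local connector_id="$1" response status body error_code
  # --write-out appends the HTTP status on its own line after the body.
  response=$(curl --silent --show-error --write-out '\n%{http_code}' \
    "https://api.anthropic.com/v1/organizations/connector_requests/${connector_id}/requesters" \
    -H 'anthropic-version: 2026-10-21' \
    -H 'anthropic-beta: ce-connectors-2026-09-16' \
    -H "Authorization: Bearer $ANTHROPIC_API_KEY") || return 1
  status=${response##*$'\n'}  # text after the last newline
  body=${response%$'\n'*}     # text before the last newline

  if [[ "$status" == 200 ]]; then
    printf '%s\n' "$body"
    return 0
  fi

  error_code=$(jq -r '.error.details.error_code // empty' <<<"$body")
  if [[ "$error_code" == too_many_connector_requests ]]; then
    # Assumption: error.message carries the hint about which filter to add.
    jq -r '.error.message' <<<"$body" >&2
    return 2
  fi

  echo "request failed with HTTP ${status}" >&2
  return 1
}
```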

### Example

```bash
curl "https://api.anthropic.com/v1/organizations/connector_requests/$DIRECTORY_CONNECTOR_ID/requesters" \
    -H 'anthropic-version: 2026-10-21' \
    -H 'anthropic-beta: ce-connectors-2026-09-16' \
    -H "Authorization: Bearer $ANTHROPIC_API_KEY"
```

#### Response (200)

```json
{
  "data": [
    {
      "actor": {
        "email_address": "email_address",
        "name": "name",
        "type": "user_actor",
        "user_id": "user_id"
      },
      "created_at": "2019-12-27T18:11:19.117Z",
      "directory_connector_id": "directory_connector_id",
      "resolution_id": "resolution_id",
      "resolved_at": "2019-12-27T18:11:19.117Z",
      "resolved_by": {
        "email_address": "email_address",
        "name": "name",
        "type": "user_actor",
        "user_id": "user_id"
      },
      "status": "approved",
      "type": "connector_request_requester"
    }
  ],
  "next_page": "next_page"
}
```
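
Since entries answered by the same decision share a `resolution_id`, a response of this shape can be grouped by decision on the client. A sketch, assuming `jq` is installed and that entries with the same `resolution_id` also share a `status`; the function name `group_by_decision` is hypothetical.

```bash
# Hypothetical helper: read one response page on stdin, group members by decision.
group_by_decision() {
  # Entries with a null resolution_id are skipped. unique drops repeated user IDs.
  # Assumption: the first entry's status applies to the whole group.
  jq -c '
    .data
    | map(select(.resolution_id != null))
    | group_by(.resolution_id)
    | map({
        resolution_id: .[0].resolution_id,
        status: .[0].status,
        members: (map(.actor.user_id) | unique)
      })
  '
}
```

Pipe the response body into `group_by_decision`. It sees one page at a time, so a decision that spans pages appears in more than one result.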

## Domain types

### Beta Connector Request Requester

- `BetaConnectorRequestRequester object`

  One member's request for the connector, listed under its Connector Request. A
  member who asked again after a decision appears once per request. An entry has
  no ID of its own.

  - `type: "connector_request_requester"`

    Object type. Always `connector_request_requester`.

    default: connector_request_requester

  - `actor: BetaConnectorUserActor or BetaConnectorAPIActor`

    The member who asked, as a `user_actor`.

    - `BetaConnectorUserActor object`

      A member of the organization, by identity only: their user ID, name and
      email address.

      - `type: "user_actor"`

        Actor type. Always `user_actor`.

        default: user_actor

      - `email_address: string or null`

        The member's email address; null if the account was deleted.

      - `name: string or null`

        The member's full name; null if not set or the account was deleted.

      - `user_id: string`

        Tagged ID of the user (`user_` prefix).

    - `BetaConnectorAPIActor object`

      The Admin API key that acted, identified by its ID.

      - `type: "api_actor"`

        Actor type. Always `api_actor`.

        default: api_actor

      - `api_key_id: string`

        Tagged ID of the API key (`apikey_` prefix).

  - `created_at: string`

    RFC 3339 datetime string: when the member asked.

    format: date-time

  - `directory_connector_id: string`

    The Connector Request this entry belongs to: the directory connector's ID (prefixed `mcpd_`).

  - `resolution_id: string or null`

    Identifies the decision that answered this request (prefixed `rsln_`). Same meaning as a Connector Request's `resolution_id`, and null in the same cases.

  - `resolved_at: string or null`

    RFC 3339 datetime string: when this request was decided; null while `pending`.

    format: date-time

  - `resolved_by: BetaConnectorRequestResolvedBy or null`

    Who decided this request. Same meaning as a Connector Request's `resolved_by`, and null in the same cases.

    - `BetaConnectorUserActor object`

      A member of the organization, by identity only: their user ID, name and
      email address.

    - `BetaConnectorAPIActor object`

      The Admin API key that acted, identified by its ID.

  - `status: BetaConnectorRequestStatus`

    `pending` until this request is decided, then `approved` or `denied`.

    - `"approved"`

    - `"denied"`

    - `"pending"`
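
The actor fields above are unions distinguished by `type`, and `name`, `email_address`, and `resolved_by` can be null. A minimal sketch of handling those cases, assuming `jq` is installed; the names `summarize_requesters` and `describe`, and the fallback order, are hypothetical.

```bash
# Hypothetical helper: read one response page on stdin and print
# status, requester, and decider as tab-separated columns.
summarize_requesters() {
  # describe prints "-" for null, falls back from name to email_address to
  # user_id for a user_actor, and uses api_key_id for an api_actor.
  jq -r '
    def describe:
      if . == null then "-"
      elif .type == "user_actor" then (.name // .email_address // .user_id)
      else .api_key_id
      end;
    .data[]
    | [.status, (.actor | describe), (.resolved_by | describe)]
    | @tsv
  '
}
```

`user_id` is the final fallback because it is the only identifying field on a `user_actor` that is never null.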