---
title: Resources
url: https://platform.claude.com/docs/en/api/beta/sessions/resources
---

# Resources

## Add Session Resource

**POST** `/v1/sessions/{session_id}/resources`

Attaches a previously uploaded file to a session and mounts it in the session container.

### Path parameters

- `session_id: string`

### Headers

- `"anthropic-version": optional string`

  The version of the Claude API you want to use.

  For details, see [versioning and version history](https://platform.claude.com/docs/en/api/versioning?sdk=http).

- `"anthropic-beta": optional array of AnthropicBeta`

  This endpoint is in beta: although the header is typed as optional, requests must include `managed-agents-2026-04-01` in it.

  - `string`

  - `"computer-use-2024-10-22"`

  - `"computer-use-2025-01-24"`

  - `"output-128k-2025-02-19"`

  - `"mcp-client-2025-04-04"`

  - `"mcp-client-2025-11-20"`

  - `"dev-full-thinking-2025-05-14"`

  - `"interleaved-thinking-2025-05-14"`

  - `"code-execution-2025-05-22"`

  - `"context-1m-2025-08-07"`

  - `"context-management-2025-06-27"`

  - `"model-context-window-exceeded-2025-08-26"`

  - `"fast-mode-2026-02-01"`

  - `"output-300k-2026-03-24"`

  - `"user-profiles-2026-03-24"`

  - `"user-profiles-2026-08-18"`

  - `"user-profiles-2026-09-04"`

  - `"advisor-tool-2026-03-01"`

  - `"managed-agents-2026-04-01"`

  - `"dreaming-2026-04-21"`

  - `"thinking-token-count-2026-05-13"`

  - `"server-side-fallback-2026-06-01"`

  - `"server-side-fallback-2026-07-01"`

  - `"fallback-credit-2026-06-01"`

  - `"fallback-credit-2026-07-01"`

  - `"agent-memory-2026-07-22"`

  - `"mid-conversation-tool-changes-2026-07-01"`

  - `"compact-2026-01-12"`

  - `"computer-use-2025-11-24"`

  - `"mcp-tunnels-2026-06-22"`

  - `"structured-outputs-2025-11-13"`

  - `"task-budgets-2026-03-13"`

  - `"thinking-display-updates-2026-08-18"`

  - `"mid-conversation-output-config-2026-07-01"`

  - `"thinking-binding-controls-2026-08-01"`

  - `"mid-conversation-system-clear-at-2026-08-21"`

  - `"compact-2026-09-04"`

  - `"inline-tools-2026-09-15"`

  - `"mcp-client-2026-09-15"`

  - `"ce-plugins-2026-09-01"`

  - `"spend-limit-reads-2026-09-26"`

  - `"telemetry-destinations-2026-08-11"`

  - `"webhooks-2026-10-07"`

  - `"admin-user-sign-out-2026-10-08"`

  - `"message-threads-2026-08-12"`

  - `"analytics-usage-cost-2026-08-24"`

  - `"experimental-claude-tag-2026-10-21"`

  - `"admin-ip-allowlist-2026-10-22"`

  - `"ce-claude-code-managed-settings-2026-10-06"`

  - `"ce-connectors-2026-09-16"`

  - `"ce-project-tags-2026-10-09"`

  - `"efs-2026-10-01"`

  - `"google-managed-data-controls-2026-09-01"`

  - `"mcp-client-2026-11-21"`

  - `"platform-efs-attestation-2026-11-05"`

  - `"resumption-2026-10-08"`

  - `"thinking-display-titles-2026-12-01"`

  - `"user-profiles-billing-2026-10-01"`

- `"anthropic-workspace-id": optional string`

  Optional header to select the Workspace for this request. The value is a Workspace ID (for example, `wrkspc_011CZkZaBF1tNoB5wlCeusgy`).

  Only needed for credentials that can act on more than one Workspace. A credential that belongs to a specific Workspace may omit it; if sent, it must match that Workspace.
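
These headers can be collected in one small wrapper. The following is a minimal sketch, assuming the version and authorization values used in this page's examples; the function name `sessions_curl` and the variable `ANTHROPIC_WORKSPACE_ID` are hypothetical.

```bash
# Hypothetical helper: runs curl with the headers these endpoints use.
# Any arguments (URL, method, body) are passed through to curl unchanged.
sessions_curl() {
  # ANTHROPIC_WORKSPACE_ID is an assumed variable name. The workspace header
  # is added only when it is set, since single-Workspace credentials may omit it.
  if [ -n "${ANTHROPIC_WORKSPACE_ID:-}" ]; then
    set -- -H "anthropic-workspace-id: $ANTHROPIC_WORKSPACE_ID" "$@"
  fi
  curl -sS \
    -H 'anthropic-version: 2026-10-21' \
    -H 'anthropic-beta: managed-agents-2026-04-01' \
    -H "Authorization: Bearer $ANTHROPIC_API_KEY" \
    "$@"
}
```

For example, `sessions_curl "https://api.anthropic.com/v1/sessions/$SESSION_ID/resources"` would send the beta header on every call and the workspace header only when one is configured.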

### Body parameters

- `file_id: string`

  ID of a previously uploaded file.

  minLength: 1, maxLength: 128

- `type: "file"`

- `mount_path: optional string or null`

  Mount path in the container. Defaults to `/mnt/session/uploads/<file_id>`.

  minLength: 1, maxLength: 4096
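
One way to build this body while respecting the length limits is sketched here. The function name `file_resource_body` is hypothetical, and the sketch assumes neither value contains characters that need JSON escaping, such as quotes or backslashes.

```bash
# Hypothetical helper: prints the JSON body for adding a file resource.
# Usage: file_resource_body FILE_ID [MOUNT_PATH]
# Assumption: the arguments need no JSON escaping.
file_resource_body() {
  local file_id="${1:-}"
  local mount_path="${2:-}"
  if [ "${#file_id}" -lt 1 ] || [ "${#file_id}" -gt 128 ]; then
    echo 'file_id must be 1 to 128 characters' >&2
    return 1
  fi
  if [ "${#mount_path}" -gt 4096 ]; then
    echo 'mount_path must be at most 4096 characters' >&2
    return 1
  fi
  if [ -n "$mount_path" ]; then
    printf '{"type":"file","file_id":"%s","mount_path":"%s"}\n' "$file_id" "$mount_path"
  else
    # Omitting the field selects the default, /mnt/session/uploads/<file_id>.
    printf '{"type":"file","file_id":"%s"}\n' "$file_id"
  fi
}

file_resource_body file_011CNha8iCJcU1wXNR6q4V8w
# prints {"type":"file","file_id":"file_011CNha8iCJcU1wXNR6q4V8w"}
```

An empty `mount_path` is dropped rather than sent, because an empty string would violate its minimum length of 1.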

### Returns

- `BetaManagedAgentsFileResource object`

  - `type: "file"`

  - `id: string`

  - `created_at: string`

    Time the resource was created, as an RFC 3339 timestamp.

    format: date-time

  - `file_id: string`

  - `mount_path: string`

  - `updated_at: string`

    Time the resource was last updated, as an RFC 3339 timestamp.

    format: date-time

### Example

```bash
curl https://api.anthropic.com/v1/sessions/$SESSION_ID/resources \
    -H 'Content-Type: application/json' \
    -H 'anthropic-version: 2026-10-21' \
    -H 'anthropic-beta: managed-agents-2026-04-01' \
    -H "Authorization: Bearer $ANTHROPIC_API_KEY" \
    -d '{
          "file_id": "file_011CNha8iCJcU1wXNR6q4V8w",
          "type": "file",
          "mount_path": "/uploads/receipt.pdf"
        }'
```

#### Response (200)

```json
{
  "id": "sesrsc_011CZkZBJq5dWxk9fVLNcPht",
  "created_at": "2026-03-15T10:00:00Z",
  "file_id": "file_011CNha8iCJcU1wXNR6q4V8w",
  "mount_path": "/uploads/receipt.pdf",
  "type": "file",
  "updated_at": "2026-03-15T10:00:00Z"
}
```

### Example (Claude Platform on AWS)

```bash
curl https://aws-external-anthropic.$AWS_REGION.api.aws/v1/sessions/$SESSION_ID/resources \
    -H 'Content-Type: application/json' \
    -H 'anthropic-version: 2026-10-21' \
    -H 'anthropic-beta: managed-agents-2026-04-01' \
    --aws-sigv4 "aws:amz:$AWS_REGION:aws-external-anthropic" \
    --user "$AWS_ACCESS_KEY_ID:$AWS_SECRET_ACCESS_KEY" \
    -H "x-amz-security-token: $AWS_SESSION_TOKEN" \
    -H "anthropic-workspace-id: $ANTHROPIC_AWS_WORKSPACE_ID" \
    -d '{
          "file_id": "file_011CNha8iCJcU1wXNR6q4V8w",
          "type": "file",
          "mount_path": "/uploads/receipt.pdf"
        }'
```

### Example (Google Cloud, Anthropic managed)

```bash
curl https://claude.googleapis.com/v1/projects/$ANTHROPIC_GOOGLE_CLOUD_PROJECT/locations/global/workspaces/$ANTHROPIC_GOOGLE_CLOUD_WORKSPACE_ID/invoke/v1/sessions/$SESSION_ID/resources \
    -H 'Content-Type: application/json' \
    -H 'anthropic-version: 2026-10-21' \
    -H 'anthropic-beta: managed-agents-2026-04-01' \
    -H "Authorization: Bearer $(gcloud auth application-default print-access-token)" \
    -d '{
          "file_id": "file_011CNha8iCJcU1wXNR6q4V8w",
          "type": "file",
          "mount_path": "/uploads/receipt.pdf"
        }'
```

## List Session Resources

**GET** `/v1/sessions/{session_id}/resources`

Lists the files, GitHub repositories, and memory stores attached to a session.

### Path parameters

- `session_id: string`

### Query parameters

- `limit: optional number`

  Maximum number of resources to return per page, up to 1000. If omitted, all resources are returned.

  format: int32, maximum: 1000

- `page: optional string`

  Opaque cursor from a previous response's `next_page` field.

### Headers

- `"anthropic-version": optional string`

  The version of the Claude API you want to use.

  For details, see [versioning and version history](https://platform.claude.com/docs/en/api/versioning?sdk=http).

- `"anthropic-beta": optional array of AnthropicBeta`

  This endpoint is in beta: although the header is typed as optional, requests must include `managed-agents-2026-04-01` in it.

  - `string`

  - `"computer-use-2024-10-22"`

  - `"computer-use-2025-01-24"`

  - `"output-128k-2025-02-19"`

  - `"mcp-client-2025-04-04"`

  - `"mcp-client-2025-11-20"`

  - `"dev-full-thinking-2025-05-14"`

  - `"interleaved-thinking-2025-05-14"`

  - `"code-execution-2025-05-22"`

  - `"context-1m-2025-08-07"`

  - `"context-management-2025-06-27"`

  - `"model-context-window-exceeded-2025-08-26"`

  - `"fast-mode-2026-02-01"`

  - `"output-300k-2026-03-24"`

  - `"user-profiles-2026-03-24"`

  - `"user-profiles-2026-08-18"`

  - `"user-profiles-2026-09-04"`

  - `"advisor-tool-2026-03-01"`

  - `"managed-agents-2026-04-01"`

  - `"dreaming-2026-04-21"`

  - `"thinking-token-count-2026-05-13"`

  - `"server-side-fallback-2026-06-01"`

  - `"server-side-fallback-2026-07-01"`

  - `"fallback-credit-2026-06-01"`

  - `"fallback-credit-2026-07-01"`

  - `"agent-memory-2026-07-22"`

  - `"mid-conversation-tool-changes-2026-07-01"`

  - `"compact-2026-01-12"`

  - `"computer-use-2025-11-24"`

  - `"mcp-tunnels-2026-06-22"`

  - `"structured-outputs-2025-11-13"`

  - `"task-budgets-2026-03-13"`

  - `"thinking-display-updates-2026-08-18"`

  - `"mid-conversation-output-config-2026-07-01"`

  - `"thinking-binding-controls-2026-08-01"`

  - `"mid-conversation-system-clear-at-2026-08-21"`

  - `"compact-2026-09-04"`

  - `"inline-tools-2026-09-15"`

  - `"mcp-client-2026-09-15"`

  - `"ce-plugins-2026-09-01"`

  - `"spend-limit-reads-2026-09-26"`

  - `"telemetry-destinations-2026-08-11"`

  - `"webhooks-2026-10-07"`

  - `"admin-user-sign-out-2026-10-08"`

  - `"message-threads-2026-08-12"`

  - `"analytics-usage-cost-2026-08-24"`

  - `"experimental-claude-tag-2026-10-21"`

  - `"admin-ip-allowlist-2026-10-22"`

  - `"ce-claude-code-managed-settings-2026-10-06"`

  - `"ce-connectors-2026-09-16"`

  - `"ce-project-tags-2026-10-09"`

  - `"efs-2026-10-01"`

  - `"google-managed-data-controls-2026-09-01"`

  - `"mcp-client-2026-11-21"`

  - `"platform-efs-attestation-2026-11-05"`

  - `"resumption-2026-10-08"`

  - `"thinking-display-titles-2026-12-01"`

  - `"user-profiles-billing-2026-10-01"`

- `"anthropic-workspace-id": optional string`

  Optional header to select the Workspace for this request. The value is a Workspace ID (for example, `wrkspc_011CZkZaBF1tNoB5wlCeusgy`).

  Only needed for credentials that can act on more than one Workspace. A credential that belongs to a specific Workspace may omit it; if sent, it must match that Workspace.

### Returns

- `data: array of BetaManagedAgentsSessionResource`

  Resources for the session, ordered by `created_at`.

  - `BetaManagedAgentsGitHubRepositoryResource object`

    - `type: "github_repository"`

    - `id: string`

    - `created_at: string`

      Time the resource was created, as an RFC 3339 timestamp.

      format: date-time

    - `mount_path: string`

    - `updated_at: string`

      Time the resource was last updated, as an RFC 3339 timestamp.

      format: date-time

    - `url: string`

    - `checkout: optional BetaManagedAgentsBranchCheckout or BetaManagedAgentsCommitCheckout or null`

      - `BetaManagedAgentsBranchCheckout object`

        - `type: "branch"`

        - `name: string`

          Branch name to check out.

          minLength: 1, maxLength: 255

      - `BetaManagedAgentsCommitCheckout object`

        - `type: "commit"`

        - `sha: string`

          Full commit SHA to check out.

          minLength: 7, maxLength: 64, pattern: `^[0-9a-fA-F]+$`

  - `BetaManagedAgentsFileResource object`

    - `type: "file"`

    - `id: string`

    - `created_at: string`

      Time the resource was created, as an RFC 3339 timestamp.

      format: date-time

    - `file_id: string`

    - `mount_path: string`

    - `updated_at: string`

      Time the resource was last updated, as an RFC 3339 timestamp.

      format: date-time

  - `BetaManagedAgentsMemoryStoreResource object`

    A memory store attached to an agent session.

    - `type: "memory_store"`

    - `memory_store_id: string`

      The memory store ID (`memstore_...`). Must belong to the caller's organization and workspace.

      pattern: `^memstore_[a-zA-Z0-9_]+$`

    - `access: optional "read_write" or "read_only" or null`

      Access mode for the mounted store. Defaults to `read_write`. `read_only` mounts the store as a read-only filesystem.

      - `"read_write"`

      - `"read_only"`

    - `description: optional string`

      Description of the memory store, snapshotted at attach time. Rendered into the agent's system prompt. Empty string when the store has no description.

    - `instructions: optional string or null`

      Per-attachment guidance for the agent on how to use this store. Rendered into the memory section of the system prompt. Maximum 4096 characters.

      maxLength: 4096

    - `mount_path: optional string or null`

      Filesystem path where the store is mounted in the session container (for example, `/mnt/memory/user-preferences`). Derived from the store's name. Output-only.

    - `name: optional string or null`

      Display name of the memory store, snapshotted at attach time. Later edits to the store's name do not propagate to this resource.

- `next_page: optional string or null`

  Opaque cursor for the next page, passed as the `page` query parameter. `null` when there are no more results.
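
Fetching every page comes down to feeding each `next_page` value back as `page` until it is null. This is a minimal sketch: the function name `list_all_resources` and the page size of 100 are illustrative assumptions, and the cursor is read with `sed` to avoid extra dependencies.

```bash
# Hypothetical helper: prints each page of a session's resources.
# Usage: list_all_resources SESSION_ID
list_all_resources() {
  local url="https://api.anthropic.com/v1/sessions/$1/resources"
  local page='' body
  while :; do
    # Assumed page size of 100; the documented maximum is 1000.
    set -- --data-urlencode 'limit=100'
    if [ -n "$page" ]; then
      set -- "$@" --data-urlencode "page=$page"
    fi
    # -G sends the encoded fields as a query string on a GET request.
    body=$(curl -sS --fail -G "$url" "$@" \
      -H 'anthropic-version: 2026-10-21' \
      -H 'anthropic-beta: managed-agents-2026-04-01' \
      -H "Authorization: Bearer $ANTHROPIC_API_KEY") || return 1
    printf '%s\n' "$body"
    # Matches only a quoted cursor, so a null or absent next_page yields ''.
    page=$(printf '%s\n' "$body" |
      sed -n 's/.*"next_page"[[:space:]]*:[[:space:]]*"\([^"]*\)".*/\1/p')
    [ -n "$page" ] || break
  done
}
```

The cursor is URL-encoded because it is opaque and can contain reserved characters such as `=`.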

### Example

```bash
curl https://api.anthropic.com/v1/sessions/$SESSION_ID/resources \
    -H 'anthropic-version: 2026-10-21' \
    -H 'anthropic-beta: managed-agents-2026-04-01' \
    -H "Authorization: Bearer $ANTHROPIC_API_KEY"
```

#### Response (200)

```json
{
  "data": [
    {
      "id": "sesrsc_011CZkZBJq5dWxk9fVLNcPht",
      "created_at": "2026-03-15T10:00:00Z",
      "file_id": "file_011CNha8iCJcU1wXNR6q4V8w",
      "mount_path": "/uploads/receipt.pdf",
      "type": "file",
      "updated_at": "2026-03-15T10:00:00Z"
    },
    {
      "id": "sesrsc_011CZkZCKr6eXym1gWMPdQiu",
      "created_at": "2026-03-15T10:00:00Z",
      "mount_path": "/workspace/example-repo",
      "type": "github_repository",
      "updated_at": "2026-03-15T10:00:00Z",
      "url": "https://github.com/example-org/example-repo",
      "checkout": {
        "name": "main",
        "type": "branch"
      }
    }
  ],
  "next_page": "page_MjAyNS0wNS0xNFQwMDowMDowMFo="
}
```

### Example (Claude Platform on AWS)

```bash
curl https://aws-external-anthropic.$AWS_REGION.api.aws/v1/sessions/$SESSION_ID/resources \
    -H 'anthropic-version: 2026-10-21' \
    -H 'anthropic-beta: managed-agents-2026-04-01' \
    --aws-sigv4 "aws:amz:$AWS_REGION:aws-external-anthropic" \
    --user "$AWS_ACCESS_KEY_ID:$AWS_SECRET_ACCESS_KEY" \
    -H "x-amz-security-token: $AWS_SESSION_TOKEN" \
    -H "anthropic-workspace-id: $ANTHROPIC_AWS_WORKSPACE_ID"
```

### Example (Google Cloud, Anthropic managed)

```bash
curl https://claude.googleapis.com/v1/projects/$ANTHROPIC_GOOGLE_CLOUD_PROJECT/locations/global/workspaces/$ANTHROPIC_GOOGLE_CLOUD_WORKSPACE_ID/invoke/v1/sessions/$SESSION_ID/resources \
    -H 'anthropic-version: 2026-10-21' \
    -H 'anthropic-beta: managed-agents-2026-04-01' \
    -H "Authorization: Bearer $(gcloud auth application-default print-access-token)"
```

## Get Session Resource

**GET** `/v1/sessions/{session_id}/resources/{resource_id}`

Retrieves a single resource attached to a session.

### Path parameters

- `session_id: string`

- `resource_id: string`

### Headers

- `"anthropic-version": optional string`

  The version of the Claude API you want to use.

  For details, see [versioning and version history](https://platform.claude.com/docs/en/api/versioning?sdk=http).

- `"anthropic-beta": optional array of AnthropicBeta`

  This endpoint is in beta: although the header is typed as optional, requests must include `managed-agents-2026-04-01` in it.

  - `string`

  - `"computer-use-2024-10-22"`

  - `"computer-use-2025-01-24"`

  - `"output-128k-2025-02-19"`

  - `"mcp-client-2025-04-04"`

  - `"mcp-client-2025-11-20"`

  - `"dev-full-thinking-2025-05-14"`

  - `"interleaved-thinking-2025-05-14"`

  - `"code-execution-2025-05-22"`

  - `"context-1m-2025-08-07"`

  - `"context-management-2025-06-27"`

  - `"model-context-window-exceeded-2025-08-26"`

  - `"fast-mode-2026-02-01"`

  - `"output-300k-2026-03-24"`

  - `"user-profiles-2026-03-24"`

  - `"user-profiles-2026-08-18"`

  - `"user-profiles-2026-09-04"`

  - `"advisor-tool-2026-03-01"`

  - `"managed-agents-2026-04-01"`

  - `"dreaming-2026-04-21"`

  - `"thinking-token-count-2026-05-13"`

  - `"server-side-fallback-2026-06-01"`

  - `"server-side-fallback-2026-07-01"`

  - `"fallback-credit-2026-06-01"`

  - `"fallback-credit-2026-07-01"`

  - `"agent-memory-2026-07-22"`

  - `"mid-conversation-tool-changes-2026-07-01"`

  - `"compact-2026-01-12"`

  - `"computer-use-2025-11-24"`

  - `"mcp-tunnels-2026-06-22"`

  - `"structured-outputs-2025-11-13"`

  - `"task-budgets-2026-03-13"`

  - `"thinking-display-updates-2026-08-18"`

  - `"mid-conversation-output-config-2026-07-01"`

  - `"thinking-binding-controls-2026-08-01"`

  - `"mid-conversation-system-clear-at-2026-08-21"`

  - `"compact-2026-09-04"`

  - `"inline-tools-2026-09-15"`

  - `"mcp-client-2026-09-15"`

  - `"ce-plugins-2026-09-01"`

  - `"spend-limit-reads-2026-09-26"`

  - `"telemetry-destinations-2026-08-11"`

  - `"webhooks-2026-10-07"`

  - `"admin-user-sign-out-2026-10-08"`

  - `"message-threads-2026-08-12"`

  - `"analytics-usage-cost-2026-08-24"`

  - `"experimental-claude-tag-2026-10-21"`

  - `"admin-ip-allowlist-2026-10-22"`

  - `"ce-claude-code-managed-settings-2026-10-06"`

  - `"ce-connectors-2026-09-16"`

  - `"ce-project-tags-2026-10-09"`

  - `"efs-2026-10-01"`

  - `"google-managed-data-controls-2026-09-01"`

  - `"mcp-client-2026-11-21"`

  - `"platform-efs-attestation-2026-11-05"`

  - `"resumption-2026-10-08"`

  - `"thinking-display-titles-2026-12-01"`

  - `"user-profiles-billing-2026-10-01"`

- `"anthropic-workspace-id": optional string`

  Optional header to select the Workspace for this request. The value is a Workspace ID (for example, `wrkspc_011CZkZaBF1tNoB5wlCeusgy`).

  Only needed for credentials that can act on more than one Workspace. A credential that belongs to a specific Workspace may omit it; if sent, it must match that Workspace.

### Returns

- `BetaManagedAgentsGitHubRepositoryResource object`

  - `type: "github_repository"`

  - `id: string`

  - `created_at: string`

    Time the resource was created, as an RFC 3339 timestamp.

    format: date-time

  - `mount_path: string`

  - `updated_at: string`

    Time the resource was last updated, as an RFC 3339 timestamp.

    format: date-time

  - `url: string`

  - `checkout: optional BetaManagedAgentsBranchCheckout or BetaManagedAgentsCommitCheckout or null`

    - `BetaManagedAgentsBranchCheckout object`

      - `type: "branch"`

      - `name: string`

        Branch name to check out.

        minLength: 1, maxLength: 255

    - `BetaManagedAgentsCommitCheckout object`

      - `type: "commit"`

      - `sha: string`

        Full commit SHA to check out.

        minLength: 7, maxLength: 64, pattern: `^[0-9a-fA-F]+$`

- `BetaManagedAgentsFileResource object`

  - `type: "file"`

  - `id: string`

  - `created_at: string`

    Time the resource was created, as an RFC 3339 timestamp.

    format: date-time

  - `file_id: string`

  - `mount_path: string`

  - `updated_at: string`

    Time the resource was last updated, as an RFC 3339 timestamp.

    format: date-time

- `BetaManagedAgentsMemoryStoreResource object`

  A memory store attached to an agent session.

  - `type: "memory_store"`

  - `memory_store_id: string`

    The memory store ID (`memstore_...`). Must belong to the caller's organization and workspace.

    pattern: `^memstore_[a-zA-Z0-9_]+$`

  - `access: optional "read_write" or "read_only" or null`

    Access mode for the mounted store. Defaults to `read_write`. `read_only` mounts the store as a read-only filesystem.

    - `"read_write"`

    - `"read_only"`

  - `description: optional string`

    Description of the memory store, snapshotted at attach time. Rendered into the agent's system prompt. Empty string when the store has no description.

  - `instructions: optional string or null`

    Per-attachment guidance for the agent on how to use this store. Rendered into the memory section of the system prompt. Maximum 4096 characters.

    maxLength: 4096

  - `mount_path: optional string or null`

    Filesystem path where the store is mounted in the session container (for example, `/mnt/memory/user-preferences`). Derived from the store's name. Output-only.

  - `name: optional string or null`

    Display name of the memory store, snapshotted at attach time. Later edits to the store's name do not propagate to this resource.
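
Because the response can take any of these three shapes, a client would typically branch on `type` before reading variant-specific fields. The sketch here uses a hypothetical `resource_source` function and plain text matching, assuming a single resource object on standard input.

```bash
# Hypothetical helper: reads one resource object on stdin and prints the
# field that identifies its source (url, file_id, or memory_store_id).
resource_source() {
  local json key
  # Remove whitespace so pretty-printed and compact JSON match the same way.
  json=$(tr -d ' \t\r\n')
  case $json in
    *'"type":"github_repository"'*) key=url ;;
    *'"type":"file"'*)              key=file_id ;;
    *'"type":"memory_store"'*)      key=memory_store_id ;;
    *) echo 'unrecognized resource type' >&2; return 1 ;;
  esac
  # Extract the quoted value that follows the selected key.
  printf '%s\n' "$json" | sed -n "s/.*\"$key\":\"\([^\"]*\)\".*/\1/p"
}

echo '{"type": "file", "file_id": "file_011CNha8iCJcU1wXNR6q4V8w"}' | resource_source
# prints file_011CNha8iCJcU1wXNR6q4V8w
```

Matching the full `type` value keeps the nested `checkout.type` (`branch` or `commit`) from being mistaken for the resource type. A JSON parser is the sturdier choice for anything beyond a quick script.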

### Example

```bash
curl https://api.anthropic.com/v1/sessions/$SESSION_ID/resources/$RESOURCE_ID \
    -H 'anthropic-version: 2026-10-21' \
    -H 'anthropic-beta: managed-agents-2026-04-01' \
    -H "Authorization: Bearer $ANTHROPIC_API_KEY"
```

#### Response (200)

```json
{
  "id": "sesrsc_011CZkZCKr6eXym1gWMPdQiu",
  "created_at": "2026-03-15T10:00:00Z",
  "mount_path": "/workspace/example-repo",
  "type": "github_repository",
  "updated_at": "2026-03-15T10:00:00Z",
  "url": "https://github.com/example-org/example-repo",
  "checkout": {
    "name": "main",
    "type": "branch"
  }
}
```

### Example (Claude Platform on AWS)

```bash
curl https://aws-external-anthropic.$AWS_REGION.api.aws/v1/sessions/$SESSION_ID/resources/$RESOURCE_ID \
    -H 'anthropic-version: 2026-10-21' \
    -H 'anthropic-beta: managed-agents-2026-04-01' \
    --aws-sigv4 "aws:amz:$AWS_REGION:aws-external-anthropic" \
    --user "$AWS_ACCESS_KEY_ID:$AWS_SECRET_ACCESS_KEY" \
    -H "x-amz-security-token: $AWS_SESSION_TOKEN" \
    -H "anthropic-workspace-id: $ANTHROPIC_AWS_WORKSPACE_ID"
```

### Example (Google Cloud, Anthropic managed)

```bash
curl https://claude.googleapis.com/v1/projects/$ANTHROPIC_GOOGLE_CLOUD_PROJECT/locations/global/workspaces/$ANTHROPIC_GOOGLE_CLOUD_WORKSPACE_ID/invoke/v1/sessions/$SESSION_ID/resources/$RESOURCE_ID \
    -H 'anthropic-version: 2026-10-21' \
    -H 'anthropic-beta: managed-agents-2026-04-01' \
    -H "Authorization: Bearer $(gcloud auth application-default print-access-token)"
```

## Update Session Resource

**POST** `/v1/sessions/{session_id}/resources/{resource_id}`

Replaces the authorization token of a resource attached to a session.

### Path parameters

- `session_id: string`

- `resource_id: string`

### Headers

- `"anthropic-version": optional string`

  The version of the Claude API you want to use.

  For details, see [versioning and version history](https://platform.claude.com/docs/en/api/versioning?sdk=http).

- `"anthropic-beta": optional array of AnthropicBeta`

  This endpoint is in beta: although the header is typed as optional, requests must include `managed-agents-2026-04-01` in it.

  - `string`

  - `"computer-use-2024-10-22"`

  - `"computer-use-2025-01-24"`

  - `"output-128k-2025-02-19"`

  - `"mcp-client-2025-04-04"`

  - `"mcp-client-2025-11-20"`

  - `"dev-full-thinking-2025-05-14"`

  - `"interleaved-thinking-2025-05-14"`

  - `"code-execution-2025-05-22"`

  - `"context-1m-2025-08-07"`

  - `"context-management-2025-06-27"`

  - `"model-context-window-exceeded-2025-08-26"`

  - `"fast-mode-2026-02-01"`

  - `"output-300k-2026-03-24"`

  - `"user-profiles-2026-03-24"`

  - `"user-profiles-2026-08-18"`

  - `"user-profiles-2026-09-04"`

  - `"advisor-tool-2026-03-01"`

  - `"managed-agents-2026-04-01"`

  - `"dreaming-2026-04-21"`

  - `"thinking-token-count-2026-05-13"`

  - `"server-side-fallback-2026-06-01"`

  - `"server-side-fallback-2026-07-01"`

  - `"fallback-credit-2026-06-01"`

  - `"fallback-credit-2026-07-01"`

  - `"agent-memory-2026-07-22"`

  - `"mid-conversation-tool-changes-2026-07-01"`

  - `"compact-2026-01-12"`

  - `"computer-use-2025-11-24"`

  - `"mcp-tunnels-2026-06-22"`

  - `"structured-outputs-2025-11-13"`

  - `"task-budgets-2026-03-13"`

  - `"thinking-display-updates-2026-08-18"`

  - `"mid-conversation-output-config-2026-07-01"`

  - `"thinking-binding-controls-2026-08-01"`

  - `"mid-conversation-system-clear-at-2026-08-21"`

  - `"compact-2026-09-04"`

  - `"inline-tools-2026-09-15"`

  - `"mcp-client-2026-09-15"`

  - `"ce-plugins-2026-09-01"`

  - `"spend-limit-reads-2026-09-26"`

  - `"telemetry-destinations-2026-08-11"`

  - `"webhooks-2026-10-07"`

  - `"admin-user-sign-out-2026-10-08"`

  - `"message-threads-2026-08-12"`

  - `"analytics-usage-cost-2026-08-24"`

  - `"experimental-claude-tag-2026-10-21"`

  - `"admin-ip-allowlist-2026-10-22"`

  - `"ce-claude-code-managed-settings-2026-10-06"`

  - `"ce-connectors-2026-09-16"`

  - `"ce-project-tags-2026-10-09"`

  - `"efs-2026-10-01"`

  - `"google-managed-data-controls-2026-09-01"`

  - `"mcp-client-2026-11-21"`

  - `"platform-efs-attestation-2026-11-05"`

  - `"resumption-2026-10-08"`

  - `"thinking-display-titles-2026-12-01"`

  - `"user-profiles-billing-2026-10-01"`

- `"anthropic-workspace-id": optional string`

  Optional header to select the Workspace for this request. The value is a Workspace ID (for example, `wrkspc_011CZkZaBF1tNoB5wlCeusgy`).

  Only needed for credentials that can act on more than one Workspace. A credential that belongs to a specific Workspace may omit it; if sent, it must match that Workspace.

### Body parameters

- `authorization_token: string`

  New authorization token for the resource. Currently, only `github_repository` resources support token rotation.

  minLength: 1, maxLength: 4096
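
A rotation call might look like the following sketch, which checks the length limits and sends the body on standard input. The function name `rotate_token` and the variable `NEW_GITHUB_TOKEN` are hypothetical, and the token is assumed to need no JSON escaping.

```bash
# Hypothetical helper: rotates the token on a github_repository resource.
# Usage: rotate_token SESSION_ID RESOURCE_ID
# Assumption: NEW_GITHUB_TOKEN holds the token and needs no JSON escaping.
rotate_token() {
  local token="${NEW_GITHUB_TOKEN:-}"
  if [ "${#token}" -lt 1 ] || [ "${#token}" -gt 4096 ]; then
    echo 'authorization_token must be 1 to 4096 characters' >&2
    return 1
  fi
  # "-d @-" makes curl POST the body it reads from stdin.
  printf '{"authorization_token":"%s"}' "$token" |
    curl -sS --fail "https://api.anthropic.com/v1/sessions/$1/resources/$2" \
      -H 'Content-Type: application/json' \
      -H 'anthropic-version: 2026-10-21' \
      -H 'anthropic-beta: managed-agents-2026-04-01' \
      -H "Authorization: Bearer $ANTHROPIC_API_KEY" \
      -d @-
}
```

Piping the body keeps the new GitHub token out of curl's argument list.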

### Returns

- `BetaManagedAgentsGitHubRepositoryResource object`

  - `type: "github_repository"`

  - `id: string`

  - `created_at: string`

    Time the resource was created, as an RFC 3339 timestamp.

    format: date-time

  - `mount_path: string`

  - `updated_at: string`

    Time the resource was last updated, as an RFC 3339 timestamp.

    format: date-time

  - `url: string`

  - `checkout: optional BetaManagedAgentsBranchCheckout or BetaManagedAgentsCommitCheckout or null`

    - `BetaManagedAgentsBranchCheckout object`

      - `type: "branch"`

      - `name: string`

        Branch name to check out.

        minLength: 1, maxLength: 255

    - `BetaManagedAgentsCommitCheckout object`

      - `type: "commit"`

      - `sha: string`

        Full commit SHA to check out.

        minLength: 7, maxLength: 64, pattern: `^[0-9a-fA-F]+$`

- `BetaManagedAgentsFileResource object`

  - `type: "file"`

  - `id: string`

  - `created_at: string`

    Time the resource was created, as an RFC 3339 timestamp.

    format: date-time

  - `file_id: string`

  - `mount_path: string`

  - `updated_at: string`

    Time the resource was last updated, as an RFC 3339 timestamp.

    format: date-time

- `BetaManagedAgentsMemoryStoreResource object`

  A memory store attached to an agent session.

  - `type: "memory_store"`

  - `memory_store_id: string`

    The memory store ID (`memstore_...`). Must belong to the caller's organization and workspace.

    pattern: `^memstore_[a-zA-Z0-9_]+$`

  - `access: optional "read_write" or "read_only" or null`

    Access mode for the mounted store. Defaults to `read_write`. `read_only` mounts the store as a read-only filesystem.

    - `"read_write"`

    - `"read_only"`

  - `description: optional string`

    Description of the memory store, snapshotted at attach time. Rendered into the agent's system prompt. Empty string when the store has no description.

  - `instructions: optional string or null`

    Per-attachment guidance for the agent on how to use this store. Rendered into the memory section of the system prompt. Maximum 4096 characters.

    maxLength: 4096

  - `mount_path: optional string or null`

    Filesystem path where the store is mounted in the session container (for example, `/mnt/memory/user-preferences`). Derived from the store's name. Output-only.

  - `name: optional string or null`

    Display name of the memory store, snapshotted at attach time. Later edits to the store's name do not propagate to this resource.
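
For a `github_repository` response, `checkout` is a branch, a commit, or absent. A minimal sketch of reading it follows, using a hypothetical `describe_checkout` function and assuming a single repository resource on standard input.

```bash
# Hypothetical helper: reads one github_repository resource on stdin and
# prints the branch or commit named in its checkout field.
describe_checkout() {
  local json kind key
  # Remove whitespace so pretty-printed and compact JSON match the same way.
  json=$(tr -d ' \t\r\n')
  case $json in
    *'"type":"branch"'*) kind=branch; key=name ;;
    *'"type":"commit"'*) kind=commit; key=sha ;;
    # checkout is optional and may be null.
    *) echo 'no checkout specified'; return 0 ;;
  esac
  printf '%s %s\n' "$kind" \
    "$(printf '%s\n' "$json" | sed -n "s/.*\"$key\":\"\([^\"]*\)\".*/\1/p")"
}

echo '{"type": "github_repository", "checkout": {"name": "main", "type": "branch"}}' | describe_checkout
# prints branch main
```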

### Example

```bash
curl https://api.anthropic.com/v1/sessions/$SESSION_ID/resources/$RESOURCE_ID \
    -H 'Content-Type: application/json' \
    -H 'anthropic-version: 2026-10-21' \
    -H 'anthropic-beta: managed-agents-2026-04-01' \
    -H "Authorization: Bearer $ANTHROPIC_API_KEY" \
    -d '{
          "authorization_token": "ghp_exampletoken"
        }'
```

#### Response (200)

```json
{
  "id": "sesrsc_011CZkZCKr6eXym1gWMPdQiu",
  "created_at": "2026-03-15T10:00:00Z",
  "mount_path": "/workspace/example-repo",
  "type": "github_repository",
  "updated_at": "2026-03-15T10:00:00Z",
  "url": "https://github.com/example-org/example-repo",
  "checkout": {
    "name": "main",
    "type": "branch"
  }
}
```

### Example (Claude Platform on AWS)

```bash
curl https://aws-external-anthropic.$AWS_REGION.api.aws/v1/sessions/$SESSION_ID/resources/$RESOURCE_ID \
    -H 'Content-Type: application/json' \
    -H 'anthropic-version: 2026-10-21' \
    -H 'anthropic-beta: managed-agents-2026-04-01' \
    --aws-sigv4 "aws:amz:$AWS_REGION:aws-external-anthropic" \
    --user "$AWS_ACCESS_KEY_ID:$AWS_SECRET_ACCESS_KEY" \
    -H "x-amz-security-token: $AWS_SESSION_TOKEN" \
    -H "anthropic-workspace-id: $ANTHROPIC_AWS_WORKSPACE_ID" \
    -d '{
          "authorization_token": "ghp_exampletoken"
        }'
```

### Example (Google Cloud, Anthropic managed)

```bash
curl https://claude.googleapis.com/v1/projects/$ANTHROPIC_GOOGLE_CLOUD_PROJECT/locations/global/workspaces/$ANTHROPIC_GOOGLE_CLOUD_WORKSPACE_ID/invoke/v1/sessions/$SESSION_ID/resources/$RESOURCE_ID \
    -H 'Content-Type: application/json' \
    -H 'anthropic-version: 2026-10-21' \
    -H 'anthropic-beta: managed-agents-2026-04-01' \
    -H "Authorization: Bearer $(gcloud auth application-default print-access-token)" \
    -d '{
          "authorization_token": "ghp_exampletoken"
        }'
```

## Delete Session Resource

**DELETE** `/v1/sessions/{session_id}/resources/{resource_id}`

Deletes a resource from a session and returns a deletion confirmation.

### Path parameters

- `session_id: string`

- `resource_id: string`

### Headers

- `"anthropic-version": optional string`

  The version of the Claude API you want to use.

  For details, see [versioning and version history](https://platform.claude.com/docs/en/api/versioning?sdk=http).

- `"anthropic-beta": optional array of AnthropicBeta`

  This endpoint is in beta: although the header is typed as optional, requests must include `managed-agents-2026-04-01` in it.

  - `string`

  - `"computer-use-2024-10-22"`

  - `"computer-use-2025-01-24"`

  - `"output-128k-2025-02-19"`

  - `"mcp-client-2025-04-04"`

  - `"mcp-client-2025-11-20"`

  - `"dev-full-thinking-2025-05-14"`

  - `"interleaved-thinking-2025-05-14"`

  - `"code-execution-2025-05-22"`

  - `"context-1m-2025-08-07"`

  - `"context-management-2025-06-27"`

  - `"model-context-window-exceeded-2025-08-26"`

  - `"fast-mode-2026-02-01"`

  - `"output-300k-2026-03-24"`

  - `"user-profiles-2026-03-24"`

  - `"user-profiles-2026-08-18"`

  - `"user-profiles-2026-09-04"`

  - `"advisor-tool-2026-03-01"`

  - `"managed-agents-2026-04-01"`

  - `"dreaming-2026-04-21"`

  - `"thinking-token-count-2026-05-13"`

  - `"server-side-fallback-2026-06-01"`

  - `"server-side-fallback-2026-07-01"`

  - `"fallback-credit-2026-06-01"`

  - `"fallback-credit-2026-07-01"`

  - `"agent-memory-2026-07-22"`

  - `"mid-conversation-tool-changes-2026-07-01"`

  - `"compact-2026-01-12"`

  - `"computer-use-2025-11-24"`

  - `"mcp-tunnels-2026-06-22"`

  - `"structured-outputs-2025-11-13"`

  - `"task-budgets-2026-03-13"`

  - `"thinking-display-updates-2026-08-18"`

  - `"mid-conversation-output-config-2026-07-01"`

  - `"thinking-binding-controls-2026-08-01"`

  - `"mid-conversation-system-clear-at-2026-08-21"`

  - `"compact-2026-09-04"`

  - `"inline-tools-2026-09-15"`

  - `"mcp-client-2026-09-15"`

  - `"ce-plugins-2026-09-01"`

  - `"spend-limit-reads-2026-09-26"`

  - `"telemetry-destinations-2026-08-11"`

  - `"webhooks-2026-10-07"`

  - `"admin-user-sign-out-2026-10-08"`

  - `"message-threads-2026-08-12"`

  - `"analytics-usage-cost-2026-08-24"`

  - `"experimental-claude-tag-2026-10-21"`

  - `"admin-ip-allowlist-2026-10-22"`

  - `"ce-claude-code-managed-settings-2026-10-06"`

  - `"ce-connectors-2026-09-16"`

  - `"ce-project-tags-2026-10-09"`

  - `"efs-2026-10-01"`

  - `"google-managed-data-controls-2026-09-01"`

  - `"mcp-client-2026-11-21"`

  - `"platform-efs-attestation-2026-11-05"`

  - `"resumption-2026-10-08"`

  - `"thinking-display-titles-2026-12-01"`

  - `"user-profiles-billing-2026-10-01"`

- `"anthropic-workspace-id": optional string`

  Optional header to select the Workspace for this request. The value is a Workspace ID (for example, `wrkspc_011CZkZaBF1tNoB5wlCeusgy`).

  Only needed for credentials that can act on more than one Workspace. A credential that belongs to a specific Workspace may omit it; if sent, it must match that Workspace.

### Returns

- `BetaManagedAgentsDeleteSessionResource object`

  Confirmation of resource deletion.

  - `type: "session_resource_deleted"`

  - `session_resource_id: string`

    ID of the deleted session resource.

  - `id: string`

    **Deprecated**: Use `session_resource_id` instead; `id` always has the same value.
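
Since `id` is deprecated here, a client can read the confirmation from `session_resource_id` alone. This sketch does so with a hypothetical `delete_resource` function, extracting the field with `sed`.

```bash
# Hypothetical helper: deletes a resource and prints the confirmed ID.
# Usage: delete_resource SESSION_ID RESOURCE_ID
delete_resource() {
  local body deleted
  body=$(curl -sS --fail -X DELETE \
    "https://api.anthropic.com/v1/sessions/$1/resources/$2" \
    -H 'anthropic-version: 2026-10-21' \
    -H 'anthropic-beta: managed-agents-2026-04-01' \
    -H "Authorization: Bearer $ANTHROPIC_API_KEY") || return 1
  # Read session_resource_id rather than the deprecated id field.
  deleted=$(printf '%s\n' "$body" |
    sed -n 's/.*"session_resource_id"[[:space:]]*:[[:space:]]*"\([^"]*\)".*/\1/p')
  if [ -z "$deleted" ]; then
    echo 'response did not include session_resource_id' >&2
    return 1
  fi
  printf 'deleted %s\n' "$deleted"
}
```

The function returns a nonzero status on an HTTP error or a missing confirmation, so a calling script can stop early.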

### Example

```bash
curl https://api.anthropic.com/v1/sessions/$SESSION_ID/resources/$RESOURCE_ID \
    -X DELETE \
    -H 'anthropic-version: 2026-10-21' \
    -H 'anthropic-beta: managed-agents-2026-04-01' \
    -H "Authorization: Bearer $ANTHROPIC_API_KEY"
```

#### Response (200)

```json
{
  "id": "sesrsc_011CZkZBJq5dWxk9fVLNcPht",
  "session_resource_id": "sesrsc_011CZkZBJq5dWxk9fVLNcPht",
  "type": "session_resource_deleted"
}
```

### Example (Claude Platform on AWS)

```bash
curl https://aws-external-anthropic.$AWS_REGION.api.aws/v1/sessions/$SESSION_ID/resources/$RESOURCE_ID \
    -X DELETE \
    -H 'anthropic-version: 2026-10-21' \
    -H 'anthropic-beta: managed-agents-2026-04-01' \
    --aws-sigv4 "aws:amz:$AWS_REGION:aws-external-anthropic" \
    --user "$AWS_ACCESS_KEY_ID:$AWS_SECRET_ACCESS_KEY" \
    -H "x-amz-security-token: $AWS_SESSION_TOKEN" \
    -H "anthropic-workspace-id: $ANTHROPIC_AWS_WORKSPACE_ID"
```

### Example (Google Cloud, Anthropic managed)

```bash
curl "https://claude.googleapis.com/v1/projects/$ANTHROPIC_GOOGLE_CLOUD_PROJECT/locations/global/workspaces/$ANTHROPIC_GOOGLE_CLOUD_WORKSPACE_ID/invoke/v1/sessions/$SESSION_ID/resources/$RESOURCE_ID" \
    -X DELETE \
    -H 'anthropic-version: 2026-10-21' \
    -H 'anthropic-beta: managed-agents-2026-04-01' \
    -H "Authorization: Bearer $(gcloud auth application-default print-access-token)"
```
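
The three curl examples share the `/v1/sessions/.../resources/...` path and differ in base URL and authentication. One way to factor out the URL part is sketched here; `resource_url` and the labels `anthropic`, `aws`, and `gcp` are hypothetical, and authentication still has to follow the matching example.

```bash
# Hypothetical helper. Usage: resource_url PLATFORM SESSION_ID RESOURCE_ID
# The platform labels are illustrative; the base URLs come from the curl examples.
resource_url() {
  case "$1" in
    anthropic)
      base="https://api.anthropic.com" ;;
    aws)
      base="https://aws-external-anthropic.${AWS_REGION}.api.aws" ;;
    gcp)
      base="https://claude.googleapis.com/v1/projects/${ANTHROPIC_GOOGLE_CLOUD_PROJECT}"
      base="${base}/locations/global/workspaces/${ANTHROPIC_GOOGLE_CLOUD_WORKSPACE_ID}/invoke" ;;
    *)
      echo "unknown platform: $1" >&2
      return 1 ;;
  esac

  # Append the path shared by all three platforms.
  printf '%s/v1/sessions/%s/resources/%s\n' "$base" "$2" "$3"
}
```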

## Domain types

### Beta Managed Agents Delete Session Resource

- `BetaManagedAgentsDeleteSessionResource object`

  Confirmation of resource deletion.

  - `type: "session_resource_deleted"`

  - `session_resource_id: string`

    ID of the deleted session resource.

  - `id: string`

    **Deprecated**: Use `session_resource_id` instead; `id` always has the same value.

### Beta Managed Agents File Resource

- `BetaManagedAgentsFileResource object`

  - `type: "file"`

  - `id: string`

  - `created_at: string`

    Time the resource was created, in RFC 3339 format.

    format: date-time

  - `file_id: string`

  - `mount_path: string`

  - `updated_at: string`

    Time the resource was last updated, in RFC 3339 format.

    format: date-time
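
RFC 3339 allows optional fractional seconds and either `Z` or a numeric offset, so a client parsing `created_at` or `updated_at` may want to accept both forms. This sketch checks only the shape of the value, not calendar validity; `is_rfc3339` is a hypothetical name.

```bash
# Hypothetical helper: succeeds when $1 has the shape of an RFC 3339 date-time.
# It does not reject out-of-range values such as month 13.
is_rfc3339() {
  date_part='[0-9]{4}-[0-9]{2}-[0-9]{2}'
  time_part='[0-9]{2}:[0-9]{2}:[0-9]{2}(\.[0-9]+)?'   # optional fractional seconds
  offset='([Zz]|[+-][0-9]{2}:[0-9]{2})'               # UTC marker or numeric offset
  printf '%s\n' "$1" | grep -Eqx "${date_part}[Tt]${time_part}${offset}"
}
```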

### Beta Managed Agents GitHub Repository Resource

- `BetaManagedAgentsGitHubRepositoryResource object`

  - `type: "github_repository"`

  - `id: string`

  - `created_at: string`

    Time the resource was created, in RFC 3339 format.

    format: date-time

  - `mount_path: string`

  - `updated_at: string`

    Time the resource was last updated, in RFC 3339 format.

    format: date-time

  - `url: string`

  - `checkout: optional BetaManagedAgentsBranchCheckout or BetaManagedAgentsCommitCheckout or null`

    - `BetaManagedAgentsBranchCheckout object`

      - `type: "branch"`

      - `name: string`

        Branch name to check out.

        minLength: 1, maxLength: 255

    - `BetaManagedAgentsCommitCheckout object`

      - `type: "commit"`

      - `sha: string`

        Full commit SHA to check out.

        minLength: 7, maxLength: 64, pattern: ^[0-9a-fA-F]+$
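
The two `checkout` variants and their constraints can be sketched as a function that validates a value and prints the corresponding object. `checkout_json` is a hypothetical name, and it assumes branch names contain no control characters.

```bash
# Hypothetical helper. Usage: checkout_json branch NAME | checkout_json commit SHA
checkout_json() {
  case "$1" in
    branch)
      # minLength: 1, maxLength: 255
      if [ "${#2}" -lt 1 ] || [ "${#2}" -gt 255 ]; then return 1; fi
      # Escape backslashes and quotes (assumption: no control characters).
      name=$(printf '%s\n' "$2" | sed 's/[\\"]/\\&/g')
      printf '{"type":"branch","name":"%s"}\n' "$name" ;;
    commit)
      # minLength: 7, maxLength: 64, hexadecimal digits only
      if [ "${#2}" -lt 7 ] || [ "${#2}" -gt 64 ]; then return 1; fi
      case "$2" in *[!0-9a-fA-F]*) return 1 ;; esac
      printf '{"type":"commit","sha":"%s"}\n' "$2" ;;
    *)
      return 1 ;;
  esac
}

checkout_json branch main   # prints {"type":"branch","name":"main"}
```

The schema accepts a `sha` as short as 7 characters while the description asks for the full SHA, so passing the full value is likely the safer choice.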

### Beta Managed Agents Memory Store Resource

- `BetaManagedAgentsMemoryStoreResource object`

  A memory store attached to an agent session.

  - `type: "memory_store"`

  - `memory_store_id: string`

    The memory store ID (`memstore_...`). Must belong to the caller's organization and workspace.

    pattern: ^memstore_[a-zA-Z0-9_]+$

  - `access: optional "read_write" or "read_only" or null`

    Access mode for the mounted store. Defaults to `read_write`. `read_only` mounts the store as a read-only filesystem.

    - `"read_write"`

    - `"read_only"`

  - `description: optional string`

    Description of the memory store, snapshotted at attach time. Rendered into the agent's system prompt. Empty string when the store has no description.

  - `instructions: optional string or null`

    Per-attachment guidance for the agent on how to use this store. Rendered into the memory section of the system prompt. Maximum 4096 characters.

    maxLength: 4096

  - `mount_path: optional string or null`

    Filesystem path where the store is mounted in the session container (for example, `/mnt/memory/user-preferences`). Derived from the store's name. Output-only.

  - `name: optional string or null`

    Display name of the memory store, snapshotted at attach time. Later edits to the store's name do not propagate to this resource.
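
The ID pattern, access modes, and instruction limit can be checked locally with a sketch like this one. `check_memory_store` is a hypothetical name, an empty access argument is assumed to mean the `read_write` default, and ownership of the store can only be verified by the server.

```bash
# Hypothetical helper. Usage: check_memory_store ID [ACCESS] [INSTRUCTIONS]
# Prints the effective access mode when all local checks pass.
check_memory_store() {
  store_id=$1
  access=${2:-read_write}   # assumption: empty means the default
  instructions=${3:-}

  # pattern: ^memstore_[a-zA-Z0-9_]+$
  case "$store_id" in memstore_?*) ;; *) return 1 ;; esac
  case "${store_id#memstore_}" in *[!a-zA-Z0-9_]*) return 1 ;; esac

  # Only the two listed access modes are accepted.
  case "$access" in read_write|read_only) ;; *) return 1 ;; esac

  # maxLength: 4096 (some shells count bytes rather than characters here)
  [ "${#instructions}" -le 4096 ] || return 1

  printf '%s\n' "$access"
}

check_memory_store memstore_example   # hypothetical ID; prints read_write
```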

### Beta Managed Agents Session Resource

- `BetaManagedAgentsSessionResource = BetaManagedAgentsGitHubRepositoryResource or BetaManagedAgentsFileResource or BetaManagedAgentsMemoryStoreResource`

  - `BetaManagedAgentsGitHubRepositoryResource object`

    - `type: "github_repository"`

    - `id: string`

    - `created_at: string`

      Time the resource was created, in RFC 3339 format.

      format: date-time

    - `mount_path: string`

    - `updated_at: string`

      Time the resource was last updated, in RFC 3339 format.

      format: date-time

    - `url: string`

    - `checkout: optional BetaManagedAgentsBranchCheckout or BetaManagedAgentsCommitCheckout or null`

      - `BetaManagedAgentsBranchCheckout object`

        - `type: "branch"`

        - `name: string`

          Branch name to check out.

          minLength: 1, maxLength: 255

      - `BetaManagedAgentsCommitCheckout object`

        - `type: "commit"`

        - `sha: string`

          Full commit SHA to check out.

          minLength: 7, maxLength: 64, pattern: ^[0-9a-fA-F]+$

  - `BetaManagedAgentsFileResource object`

    - `type: "file"`

    - `id: string`

    - `created_at: string`

      Time the resource was created, in RFC 3339 format.

      format: date-time

    - `file_id: string`

    - `mount_path: string`

    - `updated_at: string`

      Time the resource was last updated, in RFC 3339 format.

      format: date-time

  - `BetaManagedAgentsMemoryStoreResource object`

    A memory store attached to an agent session.

    - `type: "memory_store"`

    - `memory_store_id: string`

      The memory store ID (`memstore_...`). Must belong to the caller's organization and workspace.

      pattern: ^memstore_[a-zA-Z0-9_]+$

    - `access: optional "read_write" or "read_only" or null`

      Access mode for the mounted store. Defaults to `read_write`. `read_only` mounts the store as a read-only filesystem.

      - `"read_write"`

      - `"read_only"`

    - `description: optional string`

      Description of the memory store, snapshotted at attach time. Rendered into the agent's system prompt. Empty string when the store has no description.

    - `instructions: optional string or null`

      Per-attachment guidance for the agent on how to use this store. Rendered into the memory section of the system prompt. Maximum 4096 characters.

      maxLength: 4096

    - `mount_path: optional string or null`

      Filesystem path where the store is mounted in the session container (for example, `/mnt/memory/user-preferences`). Derived from the store's name. Output-only.

    - `name: optional string or null`

      Display name of the memory store, snapshotted at attach time. Later edits to the store's name do not propagate to this resource.
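
The union members carry different fields, so a client can branch on `type` before reading anything else; the memory store variant, for instance, lists no `id`. This minimal sketch assumes `jq` is installed; `describe_resource` and its output format are hypothetical, and a null `access` is assumed to mean the default.

```bash
# Hypothetical helper: reads one session resource on stdin and prints a summary line.
# Assumes jq is available. The // operator supplies a fallback for null or missing fields.
describe_resource() {
  jq -r '
    if .type == "github_repository" then
      "\(.url) @ \(.checkout.name // .checkout.sha // "no checkout") -> \(.mount_path)"
    elif .type == "file" then
      "\(.file_id) -> \(.mount_path)"
    elif .type == "memory_store" then
      "\(.memory_store_id) (\(.access // "read_write")) -> \(.mount_path // "no mount path")"
    else
      error("unknown resource type: \(.type)")
    end'
}
```

`ResourceRetrieveResponse` and `ResourceUpdateResponse` list the same three members, so the same dispatch should apply to them.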

### Resource Retrieve Response

- `ResourceRetrieveResponse = BetaManagedAgentsGitHubRepositoryResource or BetaManagedAgentsFileResource or BetaManagedAgentsMemoryStoreResource`

  The requested session resource.

  - `BetaManagedAgentsGitHubRepositoryResource object`

    - `type: "github_repository"`

    - `id: string`

    - `created_at: string`

      Time the resource was created, in RFC 3339 format.

      format: date-time

    - `mount_path: string`

    - `updated_at: string`

      Time the resource was last updated, in RFC 3339 format.

      format: date-time

    - `url: string`

    - `checkout: optional BetaManagedAgentsBranchCheckout or BetaManagedAgentsCommitCheckout or null`

      - `BetaManagedAgentsBranchCheckout object`

        - `type: "branch"`

        - `name: string`

          Branch name to check out.

          minLength: 1, maxLength: 255

      - `BetaManagedAgentsCommitCheckout object`

        - `type: "commit"`

        - `sha: string`

          Full commit SHA to check out.

          minLength: 7, maxLength: 64, pattern: ^[0-9a-fA-F]+$

  - `BetaManagedAgentsFileResource object`

    - `type: "file"`

    - `id: string`

    - `created_at: string`

      Time the resource was created, in RFC 3339 format.

      format: date-time

    - `file_id: string`

    - `mount_path: string`

    - `updated_at: string`

      Time the resource was last updated, in RFC 3339 format.

      format: date-time

  - `BetaManagedAgentsMemoryStoreResource object`

    A memory store attached to an agent session.

    - `type: "memory_store"`

    - `memory_store_id: string`

      The memory store ID (`memstore_...`). Must belong to the caller's organization and workspace.

      pattern: ^memstore_[a-zA-Z0-9_]+$

    - `access: optional "read_write" or "read_only" or null`

      Access mode for the mounted store. Defaults to `read_write`. `read_only` mounts the store as a read-only filesystem.

      - `"read_write"`

      - `"read_only"`

    - `description: optional string`

      Description of the memory store, snapshotted at attach time. Rendered into the agent's system prompt. Empty string when the store has no description.

    - `instructions: optional string or null`

      Per-attachment guidance for the agent on how to use this store. Rendered into the memory section of the system prompt. Maximum 4096 characters.

      maxLength: 4096

    - `mount_path: optional string or null`

      Filesystem path where the store is mounted in the session container (for example, `/mnt/memory/user-preferences`). Derived from the store's name. Output-only.

    - `name: optional string or null`

      Display name of the memory store, snapshotted at attach time. Later edits to the store's name do not propagate to this resource.

### Resource Update Response

- `ResourceUpdateResponse = BetaManagedAgentsGitHubRepositoryResource or BetaManagedAgentsFileResource or BetaManagedAgentsMemoryStoreResource`

  The updated session resource.

  - `BetaManagedAgentsGitHubRepositoryResource object`

    - `type: "github_repository"`

    - `id: string`

    - `created_at: string`

      Time the resource was created, in RFC 3339 format.

      format: date-time

    - `mount_path: string`

    - `updated_at: string`

      Time the resource was last updated, in RFC 3339 format.

      format: date-time

    - `url: string`

    - `checkout: optional BetaManagedAgentsBranchCheckout or BetaManagedAgentsCommitCheckout or null`

      - `BetaManagedAgentsBranchCheckout object`

        - `type: "branch"`

        - `name: string`

          Branch name to check out.

          minLength: 1, maxLength: 255

      - `BetaManagedAgentsCommitCheckout object`

        - `type: "commit"`

        - `sha: string`

          Full commit SHA to check out.

          minLength: 7, maxLength: 64, pattern: ^[0-9a-fA-F]+$

  - `BetaManagedAgentsFileResource object`

    - `type: "file"`

    - `id: string`

    - `created_at: string`

      Time the resource was created, in RFC 3339 format.

      format: date-time

    - `file_id: string`

    - `mount_path: string`

    - `updated_at: string`

      Time the resource was last updated, in RFC 3339 format.

      format: date-time

  - `BetaManagedAgentsMemoryStoreResource object`

    A memory store attached to an agent session.

    - `type: "memory_store"`

    - `memory_store_id: string`

      The memory store ID (`memstore_...`). Must belong to the caller's organization and workspace.

      pattern: ^memstore_[a-zA-Z0-9_]+$

    - `access: optional "read_write" or "read_only" or null`

      Access mode for the mounted store. Defaults to `read_write`. `read_only` mounts the store as a read-only filesystem.

      - `"read_write"`

      - `"read_only"`

    - `description: optional string`

      Description of the memory store, snapshotted at attach time. Rendered into the agent's system prompt. Empty string when the store has no description.

    - `instructions: optional string or null`

      Per-attachment guidance for the agent on how to use this store. Rendered into the memory section of the system prompt. Maximum 4096 characters.

      maxLength: 4096

    - `mount_path: optional string or null`

      Filesystem path where the store is mounted in the session container (for example, `/mnt/memory/user-preferences`). Derived from the store's name. Output-only.

    - `name: optional string or null`

      Display name of the memory store, snapshotted at attach time. Later edits to the store's name do not propagate to this resource.