---
title: Retrieve a Credential
url: https://platform.claude.com/docs/en/api/beta/vaults/credentials/retrieve
---

# Retrieve a Credential

**GET** `/v1/vaults/{vault_id}/credentials/{credential_id}`

Retrieves a single credential from a vault by its ID.

## Path parameters

- `vault_id: string`

  Identifier of the vault containing the credential.

- `credential_id: string`

  Unique identifier of the credential to retrieve.
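
A minimal sketch of how the two parameters fill the request path, using the IDs from this page's sample response. The helper name `credential_path` is hypothetical, and the sketch assumes IDs contain only URL-safe characters, so it does not percent-encode them.

```bash
# Hypothetical helper: print the request path for a vault ID and a credential ID.
# Assumption: both IDs are URL-safe, so no percent-encoding is applied.
credential_path() {
  local vault_id=${1:-} credential_id=${2:-}
  # Fail early rather than build a path with an empty segment.
  if [ -z "$vault_id" ] || [ -z "$credential_id" ]; then
    echo "vault_id and credential_id are required" >&2
    return 1
  fi
  printf '/v1/vaults/%s/credentials/%s\n' "$vault_id" "$credential_id"
}

credential_path vlt_011CZkZDLs7fYzm1hXNPeRjv vcrd_011CZkZEMt8gZan2iYPQfSkw
# → /v1/vaults/vlt_011CZkZDLs7fYzm1hXNPeRjv/credentials/vcrd_011CZkZEMt8gZan2iYPQfSkw
```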

## Headers

- `"anthropic-version": optional string`

  The version of the Claude API you want to use.

  Read more about [versioning and the version history](https://platform.claude.com/docs/en/api/versioning?sdk=http).

- `"anthropic-beta": optional array of AnthropicBeta`

  Although the header is typed as optional, this endpoint is in beta, so requests must include `managed-agents-2026-04-01` in it.

  - `string`

  - `"computer-use-2024-10-22"`

  - `"computer-use-2025-01-24"`

  - `"output-128k-2025-02-19"`

  - `"mcp-client-2025-04-04"`

  - `"mcp-client-2025-11-20"`

  - `"dev-full-thinking-2025-05-14"`

  - `"interleaved-thinking-2025-05-14"`

  - `"code-execution-2025-05-22"`

  - `"context-1m-2025-08-07"`

  - `"context-management-2025-06-27"`

  - `"model-context-window-exceeded-2025-08-26"`

  - `"fast-mode-2026-02-01"`

  - `"output-300k-2026-03-24"`

  - `"user-profiles-2026-03-24"`

  - `"user-profiles-2026-08-18"`

  - `"user-profiles-2026-09-04"`

  - `"advisor-tool-2026-03-01"`

  - `"managed-agents-2026-04-01"`

  - `"dreaming-2026-04-21"`

  - `"thinking-token-count-2026-05-13"`

  - `"server-side-fallback-2026-06-01"`

  - `"server-side-fallback-2026-07-01"`

  - `"fallback-credit-2026-06-01"`

  - `"fallback-credit-2026-07-01"`

  - `"agent-memory-2026-07-22"`

  - `"mid-conversation-tool-changes-2026-07-01"`

  - `"compact-2026-01-12"`

  - `"computer-use-2025-11-24"`

  - `"mcp-tunnels-2026-06-22"`

  - `"structured-outputs-2025-11-13"`

  - `"task-budgets-2026-03-13"`

  - `"thinking-display-updates-2026-08-18"`

  - `"mid-conversation-output-config-2026-07-01"`

  - `"thinking-binding-controls-2026-08-01"`

  - `"mid-conversation-system-clear-at-2026-08-21"`

  - `"compact-2026-09-04"`

  - `"inline-tools-2026-09-15"`

  - `"mcp-client-2026-09-15"`

  - `"ce-plugins-2026-09-01"`

  - `"spend-limit-reads-2026-09-26"`

  - `"telemetry-destinations-2026-08-11"`

  - `"webhooks-2026-10-07"`

  - `"admin-user-sign-out-2026-10-08"`

  - `"message-threads-2026-08-12"`

  - `"analytics-usage-cost-2026-08-24"`

  - `"experimental-claude-tag-2026-10-21"`

  - `"admin-ip-allowlist-2026-10-22"`

  - `"ce-claude-code-managed-settings-2026-10-06"`

  - `"ce-connectors-2026-09-16"`

  - `"ce-project-tags-2026-10-09"`

  - `"efs-2026-10-01"`

  - `"google-managed-data-controls-2026-09-01"`

  - `"mcp-client-2026-11-21"`

  - `"platform-efs-attestation-2026-11-05"`

  - `"resumption-2026-10-08"`

  - `"thinking-display-titles-2026-12-01"`

  - `"user-profiles-billing-2026-10-01"`

- `"anthropic-workspace-id": optional string`

  Optional header to select the Workspace for this request. The value is a Workspace ID (for example, `wrkspc_011CZkZaBF1tNoB5wlCeusgy`).

  Only needed when the credential that authenticates the request can act on more than one Workspace. If that credential belongs to a specific Workspace, the header may be omitted; if sent, it must match that Workspace.
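
The header rules above can be sketched as a small function that always sends the beta value and adds the Workspace header only when an ID is supplied. The helper name `request_headers` is hypothetical, the version string is copied from this page's examples, and authentication is left out because it differs by platform.

```bash
# Hypothetical helper: print one "name: value" header per line.
# Assumption: authentication headers are added separately by the caller.
request_headers() {
  local workspace_id=${1:-}
  echo 'anthropic-version: 2026-10-21'
  # Required while this endpoint is in beta.
  echo 'anthropic-beta: managed-agents-2026-04-01'
  # Send the Workspace header only when an ID was given.
  if [ -n "$workspace_id" ]; then
    printf 'anthropic-workspace-id: %s\n' "$workspace_id"
  fi
}

request_headers wrkspc_011CZkZaBF1tNoB5wlCeusgy
# → anthropic-version: 2026-10-21
# → anthropic-beta: managed-agents-2026-04-01
# → anthropic-workspace-id: wrkspc_011CZkZaBF1tNoB5wlCeusgy
```

With curl 7.55.0 or later, this output can be piped in with `-H @-`, which reads one header per line from standard input.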

## Returns

- `BetaManagedAgentsCredential object`

  A credential stored in a vault. Sensitive fields are never returned in responses.

  - `type: "vault_credential"`

  - `id: string`

    The unique ID of the credential (`vcrd_...`).

  - `archived_at: string or null`

    When the credential was archived. Null if not archived.

    format: date-time

  - `auth: BetaManagedAgentsMCPOAuthAuthResponse or BetaManagedAgentsStaticBearerAuthResponse or BetaManagedAgentsEnvironmentVariableAuthResponse`

    Authentication configuration for this credential.

    - `BetaManagedAgentsMCPOAuthAuthResponse object`

      OAuth credential details for an MCP server.

      - `type: "mcp_oauth"`

      - `mcp_server_url: string`

        URL of the MCP server this credential authenticates against.

      - `expires_at: optional string or null`

        When the credential's access token expires, in RFC 3339 format. Absent if the expiry isn't known.

        format: date-time

      - `refresh: optional BetaManagedAgentsMCPOAuthRefreshResponse or null`

        Refresh token configuration, if the credential supports token refresh.

        - `client_id: string`

          The OAuth client ID used when refreshing the access token.

        - `token_endpoint: string`

          Token endpoint URL used to refresh the access token.

        - `token_endpoint_auth: BetaManagedAgentsTokenEndpointAuthNoneResponse or BetaManagedAgentsTokenEndpointAuthBasicResponse or BetaManagedAgentsTokenEndpointAuthPostResponse`

          - `BetaManagedAgentsTokenEndpointAuthNoneResponse object`

            Token endpoint requires no client authentication.

            - `type: "none"`

          - `BetaManagedAgentsTokenEndpointAuthBasicResponse object`

            Token endpoint uses HTTP Basic authentication with client credentials.

            - `type: "client_secret_basic"`

          - `BetaManagedAgentsTokenEndpointAuthPostResponse object`

            Token endpoint authenticates the client with client credentials sent in the POST body.

            - `type: "client_secret_post"`

        - `resource: optional string or null`

          OAuth resource indicator.

        - `scope: optional string or null`

          OAuth scope for the refresh request.

    - `BetaManagedAgentsStaticBearerAuthResponse object`

      Static bearer token credential details for an MCP server.

      - `type: "static_bearer"`

      - `mcp_server_url: string`

        URL of the MCP server this credential authenticates against.

    - `BetaManagedAgentsEnvironmentVariableAuthResponse object`

      Environment variable credential details. The secret value is never returned.

      - `type: "environment_variable"`

      - `injection_location: BetaManagedAgentsInjectionLocationResponse`

        Where in the outbound request the secret value is substituted.

        - `body: boolean`

          Whether the placeholder is substituted in the request body.

        - `header: boolean`

          Whether the placeholder is substituted in request header values.

      - `networking: BetaManagedAgentsUnrestrictedCredentialNetworkingResponse or BetaManagedAgentsLimitedCredentialNetworkingResponse`

        Outbound hosts for which the secret value is substituted.

        - `BetaManagedAgentsUnrestrictedCredentialNetworkingResponse object`

          The secret is substituted on requests to any host that the session's Environment network policy allows egress to.

          - `type: "unrestricted"`

        - `BetaManagedAgentsLimitedCredentialNetworkingResponse object`

          The secret is substituted only on requests to the listed hosts.

          - `type: "limited"`

          - `allowed_hosts: array of string`

            Destination hosts for which the credential's secret is substituted into outbound requests.

            An entry without a wildcard must match the request host exactly. A wildcard entry such as `*.example.com` matches any subdomain of `example.com` but not `example.com` itself.

      - `secret_name: string`

        Name of the environment variable.

  - `created_at: string`

    When the credential was created, in RFC 3339 format.

    format: date-time

  - `metadata: map[string]`

    Arbitrary key-value metadata attached to the credential.

  - `updated_at: string`

    When the credential was last updated, in RFC 3339 format.

    format: date-time

  - `vault_id: string`

    Identifier of the vault this credential belongs to.

  - `display_name: optional string or null`

    Human-readable name for the credential.
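
The `allowed_hosts` matching rule for `limited` networking can be sketched as follows. This is a local illustration, not the service's implementation. The helper name `host_allowed` is hypothetical, and ports aren't accepted in entries.

```bash
# Hypothetical helper: succeed if $1 (a host) matches any remaining argument.
# Ports aren't accepted in entries.
host_allowed() {
  local host=$1 entry suffix
  shift
  for entry in "$@"; do
    case $entry in
      '*.'*)
        # Drop the leading "*": "*.example.com" becomes ".example.com".
        suffix=${entry#?}
        # Require at least one character before the suffix, so the bare
        # domain does not match.
        case $host in
          ?*"$suffix") return 0 ;;
        esac
        ;;
      *)
        # Entries without a wildcard must equal the host exactly.
        if [ "$host" = "$entry" ]; then return 0; fi
        ;;
    esac
  done
  return 1
}

host_allowed api.example.com '*.example.com' && echo allowed  # → allowed
host_allowed example.com '*.example.com' || echo denied       # → denied
```

Keeping the leading dot in the suffix prevents a host such as `badexample.com` from matching `*.example.com`.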

## Example

```bash
# Requires VAULT_ID, CREDENTIAL_ID, and ANTHROPIC_API_KEY to be set.
curl "https://api.anthropic.com/v1/vaults/$VAULT_ID/credentials/$CREDENTIAL_ID" \
    -H 'anthropic-version: 2026-10-21' \
    -H 'anthropic-beta: managed-agents-2026-04-01' \
    -H "Authorization: Bearer $ANTHROPIC_API_KEY"
```

### Response (200)

```json
{
  "id": "vcrd_011CZkZEMt8gZan2iYPQfSkw",
  "archived_at": null,
  "auth": {
    "mcp_server_url": "https://example-server.modelcontextprotocol.io/sse",
    "type": "static_bearer"
  },
  "created_at": "2026-03-15T10:00:00Z",
  "metadata": {
    "environment": "production"
  },
  "type": "vault_credential",
  "updated_at": "2026-03-15T10:00:00Z",
  "vault_id": "vlt_011CZkZDLs7fYzm1hXNPeRjv",
  "display_name": "Example credential"
}
```
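
The fields inside `auth` depend on `auth.type`, so a client has to branch on it before reading them. A minimal sketch, assuming `jq` is installed; the helper name `summarize_credential` and its one-line output format are hypothetical.

```bash
# Hypothetical helper: read a credential object on stdin, print a one-line summary.
# Assumption: jq is installed.
summarize_credential() {
  jq -r '
    # archived_at is null unless the credential was archived.
    (if .archived_at == null then "not archived" else "archived" end) as $state
    # environment_variable has secret_name; the other two types have mcp_server_url.
    | (if .auth.type == "environment_variable"
       then .auth.secret_name
       else .auth.mcp_server_url
       end) as $target
    # display_name may be absent or null, so fall back to the ID.
    | "\(.display_name // .id): \(.auth.type), \($target), \($state)"
  '
}
```

Piping the sample response above through `summarize_credential` prints `Example credential: static_bearer, https://example-server.modelcontextprotocol.io/sse, not archived`.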

## Example (Claude Platform on AWS)

```bash
# Signs the request with AWS Signature Version 4 instead of sending an API key.
curl "https://aws-external-anthropic.$AWS_REGION.api.aws/v1/vaults/$VAULT_ID/credentials/$CREDENTIAL_ID" \
    -H 'anthropic-version: 2026-10-21' \
    -H 'anthropic-beta: managed-agents-2026-04-01' \
    --aws-sigv4 "aws:amz:$AWS_REGION:aws-external-anthropic" \
    --user "$AWS_ACCESS_KEY_ID:$AWS_SECRET_ACCESS_KEY" \
    -H "x-amz-security-token: $AWS_SESSION_TOKEN" \
    -H "anthropic-workspace-id: $ANTHROPIC_AWS_WORKSPACE_ID"
```

## Example (Google Cloud, Anthropic managed)

```bash
# Authenticates with an access token from Application Default Credentials.
curl "https://claude.googleapis.com/v1/projects/$ANTHROPIC_GOOGLE_CLOUD_PROJECT/locations/global/workspaces/$ANTHROPIC_GOOGLE_CLOUD_WORKSPACE_ID/invoke/v1/vaults/$VAULT_ID/credentials/$CREDENTIAL_ID" \
    -H 'anthropic-version: 2026-10-21' \
    -H 'anthropic-beta: managed-agents-2026-04-01' \
    -H "Authorization: Bearer $(gcloud auth application-default print-access-token)"
```