---
title: Retrieve a Memory (Amazon Bedrock)
url: https://platform.claude.com/docs/en/api/beta/bedrock/memory_stores/memories/retrieve
---

# Retrieve a Memory (Amazon Bedrock)

**GET** `/anthropic/v1/memory_stores/{memory_store_id}/memories/{memory_id}`

Retrieves a single memory from a memory store by its ID.

## Path parameters

- `memory_store_id: string`

  The ID of the memory store that holds the memory (`memstore_...`).

- `memory_id: string`

  The ID of the memory to retrieve (`mem_...`).

## Query parameters

- `view: optional BetaManagedAgentsMemoryView`

  Whether a `memory` or `memory_version` in the response includes its `content`. Defaults to `full` on retrieve operations and to `basic` on list, create, and update operations.

  With `full`, list operations return at most 20 items per page.

  - `"basic"`

    Return the object with `content` set to `null`. The `content_size_bytes` and `content_sha256` fields remain populated, so sync clients can diff without fetching content.

  - `"full"`

    Return the object with `content` populated. On list endpoints, `view=full` caps `limit` at 20.
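
A minimal sketch of passing `view` as a query parameter, assuming the host shown in the Example section. The `memory_url` helper, the region, and both IDs are hypothetical placeholders.

```bash
# Hypothetical helper: prints the retrieve URL with an explicit `view` value.
# Usage: memory_url REGION MEMORY_STORE_ID MEMORY_ID [VIEW]
memory_url() {
  view="${4:-full}" # retrieve operations default to `full`
  case "$view" in
    basic | full) ;;
    *)
      echo "view must be basic or full" >&2
      return 1
      ;;
  esac
  printf 'https://bedrock.%s.amazonaws.com/anthropic/v1/memory_stores/%s/memories/%s?view=%s\n' \
    "$1" "$2" "$3" "$view"
}

# Assumption: the region and IDs below are placeholders.
memory_url us-east-1 memstore_example mem_example basic
# https://bedrock.us-east-1.amazonaws.com/anthropic/v1/memory_stores/memstore_example/memories/mem_example?view=basic
```

Quote the URL when you pass it to `curl`, because the shell treats an unquoted `?` as a glob character.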

## Headers

- `"anthropic-version": optional string`

  The version of the Claude API you want to use.

  See the [versioning documentation](https://platform.claude.com/docs/en/api/versioning?sdk=http) to learn more about versioning and our version history.

- `"anthropic-beta": optional array of AnthropicBeta`

  This endpoint is in beta: requests must send `managed-agents-2026-04-01` in this header.

  - `string`

  - `"computer-use-2024-10-22"`

  - `"computer-use-2025-01-24"`

  - `"output-128k-2025-02-19"`

  - `"mcp-client-2025-04-04"`

  - `"mcp-client-2025-11-20"`

  - `"dev-full-thinking-2025-05-14"`

  - `"interleaved-thinking-2025-05-14"`

  - `"code-execution-2025-05-22"`

  - `"context-1m-2025-08-07"`

  - `"context-management-2025-06-27"`

  - `"model-context-window-exceeded-2025-08-26"`

  - `"fast-mode-2026-02-01"`

  - `"output-300k-2026-03-24"`

  - `"user-profiles-2026-03-24"`

  - `"user-profiles-2026-08-18"`

  - `"user-profiles-2026-09-04"`

  - `"advisor-tool-2026-03-01"`

  - `"managed-agents-2026-04-01"`

  - `"dreaming-2026-04-21"`

  - `"thinking-token-count-2026-05-13"`

  - `"server-side-fallback-2026-06-01"`

  - `"server-side-fallback-2026-07-01"`

  - `"fallback-credit-2026-06-01"`

  - `"fallback-credit-2026-07-01"`

  - `"agent-memory-2026-07-22"`

  - `"mid-conversation-tool-changes-2026-07-01"`

  - `"compact-2026-01-12"`

  - `"computer-use-2025-11-24"`

  - `"mcp-tunnels-2026-06-22"`

  - `"structured-outputs-2025-11-13"`

  - `"task-budgets-2026-03-13"`

  - `"thinking-display-updates-2026-08-18"`

  - `"mid-conversation-output-config-2026-07-01"`

  - `"thinking-binding-controls-2026-08-01"`

  - `"mid-conversation-system-clear-at-2026-08-21"`

  - `"compact-2026-09-04"`

  - `"inline-tools-2026-09-15"`

  - `"mcp-client-2026-09-15"`

  - `"ce-plugins-2026-09-01"`

  - `"spend-limit-reads-2026-09-26"`

  - `"telemetry-destinations-2026-08-11"`

  - `"webhooks-2026-10-07"`

  - `"admin-user-sign-out-2026-10-08"`

  - `"message-threads-2026-08-12"`

  - `"analytics-usage-cost-2026-08-24"`

  - `"experimental-claude-tag-2026-10-21"`

  - `"admin-ip-allowlist-2026-10-22"`

  - `"ce-claude-code-managed-settings-2026-10-06"`

  - `"ce-connectors-2026-09-16"`

  - `"ce-project-tags-2026-10-09"`

  - `"efs-2026-10-01"`

  - `"google-managed-data-controls-2026-09-01"`

  - `"mcp-client-2026-11-21"`

  - `"platform-efs-attestation-2026-11-05"`

  - `"resumption-2026-10-08"`

  - `"thinking-display-titles-2026-12-01"`

  - `"user-profiles-billing-2026-10-01"`
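
A minimal sketch of building the `anthropic-beta` header so that it always carries the required value. Multiple values are sent as one comma-separated list. The `beta_header` helper is hypothetical.

```bash
# Hypothetical helper: prints an anthropic-beta header that always starts
# with the value this endpoint requires, followed by any extra values.
# Multiple values are joined with commas.
beta_header() {
  required="managed-agents-2026-04-01"
  value="$required"
  for beta in "$@"; do
    # Skip the required value so it is not listed twice.
    if [ "$beta" != "$required" ]; then
      value="$value,$beta"
    fi
  done
  printf 'anthropic-beta: %s\n' "$value"
}

beta_header
# anthropic-beta: managed-agents-2026-04-01
```

Pass the result to `curl` as `-H "$(beta_header)"`.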

## Returns

- `BetaManagedAgentsMemory object`

  A text document at a path inside a memory store.

  `content` is `null` when the response uses `view=basic`. `content_size_bytes` and `content_sha256` are always set, so you can detect changes without fetching the content. To retrieve, update, or delete a memory, pass its ID, which stays the same when its path changes.

  See the [memory guide](https://platform.claude.com/docs/en/managed-agents/memory?sdk=http#view-and-edit-memories) to learn more about working with memories.

  - `type: "memory"`

  - `id: string`

    The unique ID of the memory (`mem_...`). It stays the same when the memory's path changes.

    To retrieve, update, or delete the memory, pass this ID.

  - `content_sha256: string`

    The lowercase hex SHA-256 digest (64 characters) of the UTF-8 `content` bytes. The server applies no normalization, so clients can compute the same hash locally, both for staleness checks and as the value of a `content_sha256` precondition on update. Always populated, regardless of `view`.

  - `content_size_bytes: number`

    The size of the memory's `content` in UTF-8 bytes. It is set regardless of `view`.

    format: int32

  - `created_at: string`

    When this memory was created, in RFC 3339 format.

    format: date-time

  - `memory_store_id: string`

    The ID of the memory store this memory belongs to (`memstore_...`).

  - `memory_version_id: string`

    The ID of the memory version that holds the memory's current content (`memver_...`).

    Memory versions don't have a flag that marks the latest one. To identify it, compare each version's ID with this field.

    See the [memory guide](https://platform.claude.com/docs/en/managed-agents/memory?sdk=http#audit-memory-changes) to learn more about memory versions.

  - `path: string`

    Hierarchical path of the memory within the store, e.g. `/projects/foo/notes.md`. Always starts with `/`. Paths are case-sensitive and unique within a store. Maximum 1,024 bytes.

  - `updated_at: string`

    When the memory was last changed, in RFC 3339 format.

    To find out who made the change, look at `created_by` on the memory version that `memory_version_id` references.

    format: date-time

  - `content: optional string or null`

    The memory's UTF-8 text content, or `null` when the response uses `view=basic`.

    The maximum size is 100 kB (102,400 bytes).
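
A minimal sketch of a staleness check that compares a local copy against `content_size_bytes` and `content_sha256`, without fetching `content`. It assumes the local file is UTF-8 and that `sha256sum` is available (on macOS, `shasum -a 256` is an alternative). The `is_stale` helper and the sample values are hypothetical.

```bash
# Hypothetical helper: succeeds (exit 0) when the local file differs from the memory.
# Usage: is_stale FILE CONTENT_SIZE_BYTES CONTENT_SHA256
is_stale() {
  # Cheap check first: different byte counts mean different content.
  size=$(wc -c < "$1" | tr -d ' ')
  [ "$size" -eq "$2" ] || return 0
  # Hash the raw bytes; the server applies no normalization.
  sha=$(sha256sum < "$1" | cut -d ' ' -f 1)
  [ "$sha" != "$3" ]
}

# Assumption: the size and digest stand in for values from a response.
# They describe the 5-byte string "hello" with no trailing newline.
file=$(mktemp)
printf 'hello' > "$file"
if is_stale "$file" 5 2cf24dba5fb0a30e26e83b2ac5b9e29e1b161e5c1fa7425e73043362938b9824; then
  echo "stale"
else
  echo "up to date" # this branch runs
fi
rm -f "$file"
```

Because the hash covers the exact bytes, a trailing newline or a change of line endings in the local copy counts as a difference.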

## Example

```bash
curl "https://bedrock.$AWS_REGION.amazonaws.com/anthropic/v1/memory_stores/$MEMORY_STORE_ID/memories/$MEMORY_ID" \
    -H 'anthropic-version: 2026-10-21' \
    -H 'anthropic-beta: managed-agents-2026-04-01' \
    --aws-sigv4 "aws:amz:$AWS_REGION:bedrock" \
    --user "$AWS_ACCESS_KEY_ID:$AWS_SECRET_ACCESS_KEY" \
    -H "x-amz-security-token: $AWS_SESSION_TOKEN"
```
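
For use in scripts, the same request can be wrapped in a function. This is a minimal sketch, assuming curl 7.76.0 or later (for `--fail-with-body`) and the same environment variables as above. The `get_memory` helper is hypothetical. It sends the session token header only when `AWS_SESSION_TOKEN` is set, since only temporary AWS credentials include one.

```bash
# Hypothetical helper: retrieves one memory and prints the response body.
# Usage: get_memory MEMORY_STORE_ID MEMORY_ID
get_memory() {
  url="https://bedrock.$AWS_REGION.amazonaws.com/anthropic/v1/memory_stores/$1/memories/$2"

  # Reuse the positional parameters as the curl argument list.
  # --fail-with-body exits non-zero on HTTP errors but still prints the body.
  set -- --silent --show-error --fail-with-body \
    -H 'anthropic-version: 2026-10-21' \
    -H 'anthropic-beta: managed-agents-2026-04-01' \
    --aws-sigv4 "aws:amz:$AWS_REGION:bedrock" \
    --user "$AWS_ACCESS_KEY_ID:$AWS_SECRET_ACCESS_KEY"

  # Add the session token only for temporary credentials.
  if [ -n "${AWS_SESSION_TOKEN:-}" ]; then
    set -- "$@" -H "x-amz-security-token: $AWS_SESSION_TOKEN"
  fi

  curl "$@" "$url"
}
```

Call it as `get_memory "$MEMORY_STORE_ID" "$MEMORY_ID"` and check the exit status before using the output.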

### Response (200)

```json
{
  "id": "id",
  "content_sha256": "content_sha256",
  "content_size_bytes": 0,
  "created_at": "2019-12-27T18:11:19.117Z",
  "memory_store_id": "memory_store_id",
  "memory_version_id": "memory_version_id",
  "path": "path",
  "type": "memory",
  "updated_at": "2019-12-27T18:11:19.117Z",
  "content": "content"
}
```
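
Memory versions carry no flag for the latest one, so a client can read `memory_version_id` from this response and compare. This is a minimal sketch: the `current_version_id` helper, the abbreviated response, and the version IDs are hypothetical, and `sed` stands in for a real JSON parser.

```bash
# Hypothetical helper: reads a response on stdin and prints memory_version_id.
# Assumption: the key and its value appear on the same line.
current_version_id() {
  sed -n 's/.*"memory_version_id"[[:space:]]*:[[:space:]]*"\([^"]*\)".*/\1/p'
}

# Assumption: an abbreviated view=basic response with placeholder IDs.
response='{"id": "mem_example", "memory_version_id": "memver_b", "content": null}'
current=$(printf '%s\n' "$response" | current_version_id)

# Mark the version whose ID matches the memory's memory_version_id.
for version in memver_a memver_b; do
  if [ "$version" = "$current" ]; then
    echo "$version (current)"
  else
    echo "$version"
  fi
done
# memver_a
# memver_b (current)
```

A JSON-aware tool such as `jq` is a safer choice for production scripts.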