---
title: Retrieve a Memory
url: https://platform.claude.com/docs/en/api/beta/memory_stores/memories/retrieve
---

# Retrieve a Memory

See the [Amazon Bedrock version](/docs/en/api/http/beta/bedrock/memory_stores/memories/retrieve.md) of this page.

**GET** `/v1/memory_stores/{memory_store_id}/memories/{memory_id}`

Retrieve a single memory from a memory store by its ID.

## Path parameters

- `memory_store_id: string`

  The ID of the memory store that holds the memory (`memstore_...`).

- `memory_id: string`

  The ID of the memory to retrieve (`mem_...`).

## Query parameters

- `view: optional BetaManagedAgentsMemoryView`

  Controls whether a `memory` or `memory_version` in the response includes its `content`. Defaults to `full` on retrieve operations and to `basic` on list, create, and update operations.

  With `full`, list operations return at most 20 items per page.

  - `"basic"`

    Return the object with `content` set to `null`. The `content_size_bytes` and `content_sha256` fields remain populated, so sync clients can diff without fetching content.

  - `"full"`

    Return the object with `content` populated. On list endpoints, `view=full` caps `limit` at 20.
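
A minimal sketch of passing `view` on a retrieve request, assuming `curl` is installed and `ANTHROPIC_API_KEY` is set. The URL and headers follow this page's example request; the `retrieve_memory` function name and its local validation are hypothetical and not part of the API.

```bash
# Hypothetical helper (not part of the API).
# Usage: retrieve_memory STORE_ID MEMORY_ID [basic|full]
retrieve_memory() {
  local store_id="$1"
  local memory_id="$2"
  local view="${3:-full}"  # mirrors the default for retrieve operations

  # Reject anything other than the two documented values before sending.
  case "$view" in
    basic|full) ;;
    *) echo "view must be 'basic' or 'full'" >&2; return 2 ;;
  esac

  # Quote the URL so the shell does not treat '?' as a glob character.
  curl --silent --show-error --fail \
    "https://api.anthropic.com/v1/memory_stores/$store_id/memories/$memory_id?view=$view" \
    -H 'anthropic-version: 2026-10-21' \
    -H 'anthropic-beta: agent-memory-2026-07-22' \
    -H "Authorization: Bearer $ANTHROPIC_API_KEY"
}
```

For example, `retrieve_memory "$MEMORY_STORE_ID" "$MEMORY_ID" basic` should return the memory's metadata with `content` set to `null`.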

## Headers

- `"anthropic-version": optional string`

  The version of the Claude API you want to use.

  Read more about [versioning and our version history](https://platform.claude.com/docs/en/api/versioning?sdk=http).

- `"anthropic-beta": optional array of AnthropicBeta`

  Although the header is typed as optional, this endpoint is in beta, so requests must send `agent-memory-2026-07-22` or `managed-agents-2026-04-01` in this header.

  - `string`

  - `"computer-use-2024-10-22"`

  - `"computer-use-2025-01-24"`

  - `"output-128k-2025-02-19"`

  - `"mcp-client-2025-04-04"`

  - `"mcp-client-2025-11-20"`

  - `"dev-full-thinking-2025-05-14"`

  - `"interleaved-thinking-2025-05-14"`

  - `"code-execution-2025-05-22"`

  - `"context-1m-2025-08-07"`

  - `"context-management-2025-06-27"`

  - `"model-context-window-exceeded-2025-08-26"`

  - `"fast-mode-2026-02-01"`

  - `"output-300k-2026-03-24"`

  - `"user-profiles-2026-03-24"`

  - `"user-profiles-2026-08-18"`

  - `"user-profiles-2026-09-04"`

  - `"advisor-tool-2026-03-01"`

  - `"managed-agents-2026-04-01"`

  - `"dreaming-2026-04-21"`

  - `"thinking-token-count-2026-05-13"`

  - `"server-side-fallback-2026-06-01"`

  - `"server-side-fallback-2026-07-01"`

  - `"fallback-credit-2026-06-01"`

  - `"fallback-credit-2026-07-01"`

  - `"agent-memory-2026-07-22"`

  - `"mid-conversation-tool-changes-2026-07-01"`

  - `"compact-2026-01-12"`

  - `"computer-use-2025-11-24"`

  - `"mcp-tunnels-2026-06-22"`

  - `"structured-outputs-2025-11-13"`

  - `"task-budgets-2026-03-13"`

  - `"thinking-display-updates-2026-08-18"`

  - `"mid-conversation-output-config-2026-07-01"`

  - `"thinking-binding-controls-2026-08-01"`

  - `"mid-conversation-system-clear-at-2026-08-21"`

  - `"compact-2026-09-04"`

  - `"inline-tools-2026-09-15"`

  - `"mcp-client-2026-09-15"`

  - `"ce-plugins-2026-09-01"`

  - `"spend-limit-reads-2026-09-26"`

  - `"telemetry-destinations-2026-08-11"`

  - `"webhooks-2026-10-07"`

  - `"admin-user-sign-out-2026-10-08"`

  - `"message-threads-2026-08-12"`

  - `"analytics-usage-cost-2026-08-24"`

  - `"experimental-claude-tag-2026-10-21"`

  - `"admin-ip-allowlist-2026-10-22"`

  - `"ce-claude-code-managed-settings-2026-10-06"`

  - `"ce-connectors-2026-09-16"`

  - `"ce-project-tags-2026-10-09"`

  - `"efs-2026-10-01"`

  - `"google-managed-data-controls-2026-09-01"`

  - `"mcp-client-2026-11-21"`

  - `"platform-efs-attestation-2026-11-05"`

  - `"resumption-2026-10-08"`

  - `"thinking-display-titles-2026-12-01"`

  - `"user-profiles-billing-2026-10-01"`

- `"anthropic-workspace-id": optional string`

  Optional header to select the Workspace for this request. The value is a Workspace ID (for example, `wrkspc_011CZkZaBF1tNoB5wlCeusgy`).

  Only needed for credentials that can act on more than one Workspace. A credential that belongs to a specific Workspace may omit it; if sent, it must match that Workspace.
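
The header rules above can be sketched as a small wrapper that always sends the beta header and adds `anthropic-workspace-id` only when a Workspace is specified. The `memory_get` function and the `WORKSPACE_ID` variable are hypothetical names chosen for illustration; `curl` and `ANTHROPIC_API_KEY` are assumed to be available.

```bash
# Hypothetical wrapper (not part of the API).
# Usage: memory_get URL
memory_get() {
  local url="$1"

  # Collect curl arguments in the positional parameters.
  set -- \
    -H 'anthropic-version: 2026-10-21' \
    -H 'anthropic-beta: agent-memory-2026-07-22' \
    -H "Authorization: Bearer $ANTHROPIC_API_KEY"

  # WORKSPACE_ID is an assumed variable name. Send the header only when it is
  # non-empty, e.g. for credentials that can act on more than one Workspace.
  if [ -n "${WORKSPACE_ID:-}" ]; then
    set -- "$@" -H "anthropic-workspace-id: $WORKSPACE_ID"
  fi

  curl --silent --show-error --fail "$url" "$@"
}
```

Leaving `WORKSPACE_ID` unset suits a credential that belongs to a single Workspace, since such a credential may omit the header.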

## Returns

- `BetaManagedAgentsMemory object`

  A text document at a path inside a memory store.

  `content` is `null` when the response uses `view=basic`. `content_size_bytes` and `content_sha256` are always set, so you can detect changes without fetching the content. To retrieve, update, or delete a memory, pass its ID, which stays the same when its path changes.

  See the [memory guide](https://platform.claude.com/docs/en/managed-agents/memory?sdk=http#view-and-edit-memories) to learn more about working with memories.

  - `type: "memory"`

  - `id: string`

    The unique ID of the memory (`mem_...`). It stays the same when the memory's path changes.

    To retrieve, update, or delete the memory, pass this ID.

  - `content_sha256: string`

    Lowercase hex SHA-256 digest (64 characters) of the UTF-8 `content` bytes. The server applies no normalization, so clients can compute the same hash locally and use it for staleness checks or as the value of a `content_sha256` precondition on update. Always populated, regardless of `view`.

  - `content_size_bytes: number`

    The size of the memory's `content` in UTF-8 bytes. It is set regardless of `view`.

    format: int32

  - `created_at: string`

    When this memory was created, in RFC 3339 format.

    format: date-time

  - `memory_store_id: string`

    The ID of the memory store this memory belongs to (`memstore_...`).

  - `memory_version_id: string`

    The ID of the memory version that holds the memory's current content (`memver_...`).

    Memory versions don't have a flag that marks the latest one. To identify it, compare each version's ID with this field.

    See the [memory guide](https://platform.claude.com/docs/en/managed-agents/memory?sdk=http#audit-memory-changes) to learn more about memory versions.

  - `path: string`

    Hierarchical path of the memory within the store, e.g. `/projects/foo/notes.md`. Always starts with `/`. Paths are case-sensitive and unique within a store. Maximum 1,024 bytes.

  - `updated_at: string`

    When the memory was last changed, in RFC 3339 format.

    To find out who made the change, look at `created_by` on the memory version that `memory_version_id` references.

    format: date-time

  - `content: optional string or null`

    The memory's UTF-8 text content, or `null` when the response uses `view=basic`.

    The maximum size is 100 kB (102,400 bytes).
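
A minimal sketch of a local staleness check that compares a file against `content_size_bytes` and `content_sha256`. It assumes the file holds the content as UTF-8 and that GNU `sha256sum` is available. The `matches_remote` function is hypothetical, and the sample size and digest stand in for values from a real response.

```bash
# Hypothetical helper (not part of the API).
# Usage: matches_remote FILE CONTENT_SIZE_BYTES CONTENT_SHA256
# Succeeds when the local bytes match the remote memory.
matches_remote() {
  local file="$1"
  local remote_size="$2"
  local remote_sha="$3"
  local local_sha

  # Cheap check first: a different byte count means different content.
  [ "$(wc -c < "$file")" -eq "$remote_size" ] || return 1

  # sha256sum prints a lowercase hex digest followed by a file label.
  local_sha=$(sha256sum < "$file" | cut -d ' ' -f 1)
  [ "$local_sha" = "$remote_sha" ]
}

# Sample values: the size and SHA-256 digest of the five bytes "hello".
size=5
sha=2cf24dba5fb0a30e26e83b2ac5b9e29e1b161e5c1fa7425e73043362938b9824
file=$(mktemp)

printf 'hello' > "$file"
if matches_remote "$file" "$size" "$sha"; then echo "up to date"; else echo "stale"; fi  # up to date

printf 'hello\n' > "$file"
if matches_remote "$file" "$size" "$sha"; then echo "up to date"; else echo "stale"; fi  # stale

rm -f "$file"
```

Because the server applies no normalization, even a single trailing newline makes the local copy differ.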

## Example

```bash
# Retrieve a memory; view defaults to full, so content is included.
curl "https://api.anthropic.com/v1/memory_stores/$MEMORY_STORE_ID/memories/$MEMORY_ID" \
    -H 'anthropic-version: 2026-10-21' \
    -H 'anthropic-beta: agent-memory-2026-07-22' \
    -H "Authorization: Bearer $ANTHROPIC_API_KEY"
```

### Response (200)

```json
{
  "id": "id",
  "content_sha256": "content_sha256",
  "content_size_bytes": 0,
  "created_at": "2019-12-27T18:11:19.117Z",
  "memory_store_id": "memory_store_id",
  "memory_version_id": "memory_version_id",
  "path": "path",
  "type": "memory",
  "updated_at": "2019-12-27T18:11:19.117Z",
  "content": "content"
}
```
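
A short sketch of consuming a response of this shape, assuming `jq` is installed. It shows how to tell whether a known version is the current one by comparing it with `memory_version_id`, and how to extract `content` byte for byte. Both function names are hypothetical.

```bash
# Hypothetical helpers (not part of the API). Both read the response JSON on stdin.

# Usage: is_current_version VERSION_ID < response.json
# jq -e exits 0 when the comparison is true and 1 when it is false.
is_current_version() {
  jq -e --arg v "$1" '.memory_version_id == $v' > /dev/null
}

# Usage: memory_content < response.json > local_copy
# -j prints the raw string without appending a newline. When content is null
# (view=basic), nothing is printed and -e makes jq exit with a non-zero status.
memory_content() {
  jq -j -e '.content // empty'
}
```

Using `-j` rather than `-r` avoids an extra trailing newline, so the saved bytes can still match `content_sha256`.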

## Example (Claude Platform on AWS)

```bash
# Sign the request with AWS Signature Version 4 using temporary credentials.
curl "https://aws-external-anthropic.${AWS_REGION}.api.aws/v1/memory_stores/$MEMORY_STORE_ID/memories/$MEMORY_ID" \
    -H 'anthropic-version: 2026-10-21' \
    -H 'anthropic-beta: agent-memory-2026-07-22' \
    --aws-sigv4 "aws:amz:${AWS_REGION}:aws-external-anthropic" \
    --user "${AWS_ACCESS_KEY_ID}:${AWS_SECRET_ACCESS_KEY}" \
    -H "x-amz-security-token: $AWS_SESSION_TOKEN" \
    -H "anthropic-workspace-id: $ANTHROPIC_AWS_WORKSPACE_ID"
```

## Example (Google Cloud, Anthropic managed)

```bash
# Authenticate with an access token from Application Default Credentials.
curl "https://claude.googleapis.com/v1/projects/$ANTHROPIC_GOOGLE_CLOUD_PROJECT/locations/global/workspaces/$ANTHROPIC_GOOGLE_CLOUD_WORKSPACE_ID/invoke/v1/memory_stores/$MEMORY_STORE_ID/memories/$MEMORY_ID" \
    -H 'anthropic-version: 2026-10-21' \
    -H 'anthropic-beta: agent-memory-2026-07-22' \
    -H "Authorization: Bearer $(gcloud auth application-default print-access-token)"
```