---
title: Retrieve a Memory Store (Amazon Bedrock)
url: https://platform.claude.com/docs/en/api/beta/bedrock/memory_stores/retrieve
---

# Retrieve a Memory Store (Amazon Bedrock)

**GET** `/anthropic/v1/memory_stores/{memory_store_id}`

Retrieves a single memory store by its ID.

## Path parameters

- `memory_store_id: string`

  The ID of the memory store to retrieve (`memstore_...`).
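
A malformed ID can be caught locally before a request is signed and sent. This is a minimal sketch, assuming the path parameter follows the same pattern listed for `id` under Returns. The `is_memory_store_id` helper is hypothetical, and it checks only the shape of the ID, not whether the store exists.

```bash
# Hypothetical helper: succeeds when the argument has the shape of a memory store ID.
# Assumption: the path parameter uses the same pattern as the returned `id` field.
is_memory_store_id() {
  local LC_ALL=C  # keep the character ranges ASCII-only
  local pattern='^memstore_(local_)?[0-9A-Za-z]{24}$'
  [[ $1 =~ $pattern ]]
}

if is_memory_store_id "memstore_01Wf3kQ8tZxB2mVr7HcJ4aNd"; then
  echo "well-formed"  # prints "well-formed"
fi
```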

## Headers

- `"anthropic-version": optional string`

  The version of the Claude API you want to use.

  Read more about [versioning and our version history](https://platform.claude.com/docs/en/api/versioning?sdk=http).

- `"anthropic-beta": optional array of AnthropicBeta`

  This endpoint is in beta. Although the header is typed as optional, requests to this endpoint must include `managed-agents-2026-04-01` in it.

  - `string`

  - `"computer-use-2024-10-22"`

  - `"computer-use-2025-01-24"`

  - `"output-128k-2025-02-19"`

  - `"mcp-client-2025-04-04"`

  - `"mcp-client-2025-11-20"`

  - `"dev-full-thinking-2025-05-14"`

  - `"interleaved-thinking-2025-05-14"`

  - `"code-execution-2025-05-22"`

  - `"context-1m-2025-08-07"`

  - `"context-management-2025-06-27"`

  - `"model-context-window-exceeded-2025-08-26"`

  - `"fast-mode-2026-02-01"`

  - `"output-300k-2026-03-24"`

  - `"user-profiles-2026-03-24"`

  - `"user-profiles-2026-08-18"`

  - `"user-profiles-2026-09-04"`

  - `"advisor-tool-2026-03-01"`

  - `"managed-agents-2026-04-01"`

  - `"dreaming-2026-04-21"`

  - `"thinking-token-count-2026-05-13"`

  - `"server-side-fallback-2026-06-01"`

  - `"server-side-fallback-2026-07-01"`

  - `"fallback-credit-2026-06-01"`

  - `"fallback-credit-2026-07-01"`

  - `"agent-memory-2026-07-22"`

  - `"mid-conversation-tool-changes-2026-07-01"`

  - `"compact-2026-01-12"`

  - `"computer-use-2025-11-24"`

  - `"mcp-tunnels-2026-06-22"`

  - `"structured-outputs-2025-11-13"`

  - `"task-budgets-2026-03-13"`

  - `"thinking-display-updates-2026-08-18"`

  - `"mid-conversation-output-config-2026-07-01"`

  - `"thinking-binding-controls-2026-08-01"`

  - `"mid-conversation-system-clear-at-2026-08-21"`

  - `"compact-2026-09-04"`

  - `"inline-tools-2026-09-15"`

  - `"mcp-client-2026-09-15"`

  - `"ce-plugins-2026-09-01"`

  - `"spend-limit-reads-2026-09-26"`

  - `"telemetry-destinations-2026-08-11"`

  - `"webhooks-2026-10-07"`

  - `"admin-user-sign-out-2026-10-08"`

  - `"message-threads-2026-08-12"`

  - `"analytics-usage-cost-2026-08-24"`

  - `"experimental-claude-tag-2026-10-21"`

  - `"admin-ip-allowlist-2026-10-22"`

  - `"ce-claude-code-managed-settings-2026-10-06"`

  - `"ce-connectors-2026-09-16"`

  - `"ce-project-tags-2026-10-09"`

  - `"efs-2026-10-01"`

  - `"google-managed-data-controls-2026-09-01"`

  - `"mcp-client-2026-11-21"`

  - `"platform-efs-attestation-2026-11-05"`

  - `"resumption-2026-10-08"`

  - `"thinking-display-titles-2026-12-01"`

  - `"user-profiles-billing-2026-10-01"`
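
Because the header is an array with one mandatory entry, it can help to build it in one place. This is a minimal sketch that sends several beta names as a single comma-separated value. The `beta_header` helper is hypothetical, and the extra beta name in the second call is picked from the list only to illustrate the format.

```bash
# Hypothetical helper: prints an anthropic-beta header line with the required name first.
# Multiple beta names are joined with commas in one header value.
beta_header() {
  local betas=("managed-agents-2026-04-01" "$@")
  local IFS=,  # separator used by the "${betas[*]}" expansion
  printf 'anthropic-beta: %s\n' "${betas[*]}"
}

beta_header
# anthropic-beta: managed-agents-2026-04-01

beta_header context-management-2025-06-27
# anthropic-beta: managed-agents-2026-04-01,context-management-2025-06-27
```

The result can be passed to curl as `-H "$(beta_header)"`.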

## Returns

- `BetaManagedAgentsBedrockMemoryStore object`

  A `memory_store` on Amazon Bedrock: a named container for agent memories. Attach a store to a session via `resources[]`.

  - `type: "memory_store"`

  - `id: string`

    The unique ID of the memory store (`memstore_...`). Use it to attach the store to a session.

    pattern: `^memstore_(local_)?[0-9A-Za-z]{24}$`

  - `archived_at: string or null`

    When the memory store was archived. Null if the store has not been archived.

    format: date-time

  - `backend: BetaManagedAgentsMemoryStoreBackend`

    Where the store's memories are kept. This value never changes.

    - `BetaManagedAgentsManagedMemoryStoreBackend object`

      The service manages the memories. You supply no S3 bucket, and nothing is mounted in the sandbox.

      - `type: "managed"`

  - `created_at: string`

    When the memory store was created.

    format: date-time

  - `created_by: BetaManagedAgentsCallerIdentity or null`

    The caller that created the memory store. Null when no creator was recorded.

    - `BetaManagedAgentsPersonActor object`

      A person who signed in through an identity provider.

      - `type: "person_actor"`

      - `issuer: string`

        The person's identity provider.

        maxLength: 512

      - `subject: string`

        The person's subject identifier at that identity provider.

        maxLength: 1024

    - `BetaManagedAgentsRoleActor object`

      An IAM role.

      - `type: "role_actor"`

      - `arn: string`

        The IAM role's ARN.

        maxLength: 768

      - `role_id: string`

        The IAM role's unique ID.

        maxLength: 128

    - `BetaManagedAgentsIAMUserActor object`

      An IAM user.

      - `type: "iam_user_actor"`

      - `arn: string`

        The IAM user's ARN at the time of the request. Renaming the user changes its ARN but not its ID.

        maxLength: 768

      - `iam_user_id: string`

        The IAM user's unique ID.

        maxLength: 128

    - `BetaManagedAgentsRootUserActor object`

      The root user of an AWS account.

      - `type: "root_user_actor"`

      - `arn: string`

        The root user's ARN.

        maxLength: 768

  - `description: string`

    Free-text description of what the store contains. Empty string when unset.

  - `metadata: map[string]`

    Key-value pairs for your own use.

  - `name: string`

    Human-readable name for the store.

  - `resource_arn: string or null`

    The ARN of the memory store itself, not of an IAM role. This value never changes. Null for a store that was created without an ARN.

    maxLength: 512

  - `updated_at: string`

    When the memory store was last changed. Archiving the store also updates this value, but only the first time the store is archived.

    format: date-time
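
`created_by` is either null or one of four objects distinguished by `type`, and each carries different fields. One way to branch on it is sketched here, assuming `jq` is installed. The `describe_creator` helper and its output wording are hypothetical; the field names come from the schema above.

```bash
# Hypothetical helper: reads a memory store object on stdin and prints who created it.
# Assumption: jq is available on PATH.
describe_creator() {
  jq -r '
    .created_by
    | if . == null then "no creator recorded"
      elif .type == "person_actor" then "person \(.subject) at \(.issuer)"
      elif .type == "role_actor" then "role \(.role_id) (\(.arn))"
      elif .type == "iam_user_actor" then "IAM user \(.iam_user_id) (\(.arn))"
      elif .type == "root_user_actor" then "root user (\(.arn))"
      else "unrecognized creator type: \(.type)"
      end'
}

echo '{"created_by": null}' | describe_creator
# no creator recorded
```

When tracking an IAM user over time, `iam_user_id` is the more stable key, since a rename changes the ARN.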

## Example

```bash
# Reads the region, memory store ID, and AWS credentials from environment variables.
curl "https://bedrock.$AWS_REGION.amazonaws.com/anthropic/v1/memory_stores/$MEMORY_STORE_ID" \
    -H 'anthropic-version: 2026-10-21' \
    -H 'anthropic-beta: managed-agents-2026-04-01' \
    --aws-sigv4 "aws:amz:$AWS_REGION:bedrock" \
    --user "$AWS_ACCESS_KEY_ID:$AWS_SECRET_ACCESS_KEY" \
    -H "x-amz-security-token: $AWS_SESSION_TOKEN"
```
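
Temporary AWS credentials come with a session token, while long-term access keys do not. The same request can be wrapped so the token header is sent only when a token is set. This is a minimal sketch, assuming curl 7.76.0 or later for `--fail-with-body`; the `get_memory_store` name is hypothetical.

```bash
# Hypothetical wrapper around the request above; takes the memory store ID as $1.
# Assumption: curl 7.76.0 or later, with AWS_REGION and credentials already set.
get_memory_store() {
  local store_id=$1
  local args=(
    --silent --show-error
    --fail-with-body  # exit non-zero on HTTP 400 and above, still printing the body
    -H 'anthropic-version: 2026-10-21'
    -H 'anthropic-beta: managed-agents-2026-04-01'
    --aws-sigv4 "aws:amz:${AWS_REGION}:bedrock"
    --user "${AWS_ACCESS_KEY_ID}:${AWS_SECRET_ACCESS_KEY}"
  )

  # Add the token header only when a session token is present.
  if [[ -n ${AWS_SESSION_TOKEN:-} ]]; then
    args+=(-H "x-amz-security-token: ${AWS_SESSION_TOKEN}")
  fi

  curl "${args[@]}" \
    "https://bedrock.${AWS_REGION}.amazonaws.com/anthropic/v1/memory_stores/${store_id}"
}
```

Call it as `get_memory_store "$MEMORY_STORE_ID"` and check the exit status before parsing the output.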

### Response (200)

```json
{
  "id": "memstore_01Wf3kQ8tZxB2mVr7HcJ4aNd",
  "archived_at": null,
  "backend": {
    "type": "managed"
  },
  "created_at": "2026-03-15T10:00:00Z",
  "created_by": {
    "arn": "arn:aws:iam::111122223333:role/ExampleRole",
    "role_id": "AROAEXAMPLEID",
    "type": "role_actor"
  },
  "description": "Per-user preferences and project context.",
  "metadata": {},
  "name": "User Preferences",
  "resource_arn": null,
  "type": "memory_store",
  "updated_at": "2026-03-15T10:00:00Z"
}
```
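
The response has no separate status field, so whether a store is archived can be read from `archived_at`. This is a minimal sketch, assuming `jq` is installed. The `summarize_store` helper and its output wording are hypothetical, and the input is trimmed to three fields of the response above.

```bash
# Hypothetical helper: reads a memory store object on stdin and prints a one-line summary.
# Assumption: jq is available on PATH.
summarize_store() {
  jq -r '
    (if .archived_at == null then "not archived"
     else "archived at \(.archived_at)" end) as $state
    | "\(.name) (\(.id)): \($state)"'
}

summarize_store <<'JSON'
{
  "id": "memstore_01Wf3kQ8tZxB2mVr7HcJ4aNd",
  "archived_at": null,
  "name": "User Preferences"
}
JSON
# User Preferences (memstore_01Wf3kQ8tZxB2mVr7HcJ4aNd): not archived
```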