---
title: Retrieve a Memory Store
url: https://platform.claude.com/docs/en/api/beta/memory_stores/retrieve
---

# Retrieve a Memory Store

See the [Amazon Bedrock version](/docs/en/api/http/beta/bedrock/memory_stores/retrieve.md) of this page.

**GET** `/v1/memory_stores/{memory_store_id}`

Retrieves a single memory store by its ID.

## Path parameters

- `memory_store_id: string`

  The ID of the memory store to retrieve (`memstore_...`).
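
A minimal sketch of substituting the path parameter into the request URL. The helper name `memory_store_url` and the ID `memstore_example` are hypothetical, and checking the `memstore_` prefix locally is an assumed convenience, not something the API requires of clients.

```bash
# Hypothetical helper: print the retrieve URL for a memory store ID.
# Assumption: an ID that lacks the memstore_ prefix is a caller mistake.
memory_store_url() {
  case "$1" in
    memstore_?*)
      printf 'https://api.anthropic.com/v1/memory_stores/%s\n' "$1"
      ;;
    *)
      printf 'unexpected memory store ID: %s\n' "$1" >&2
      return 1
      ;;
  esac
}

# memstore_example is a placeholder, not a real store.
memory_store_url memstore_example
```

The check catches an empty or mistyped `$MEMORY_STORE_ID` before any request is sent. It can't tell whether the store exists.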

## Headers

- `"anthropic-version": optional string`

  The version of the Claude API you want to use.

  See [versioning and version history](https://platform.claude.com/docs/en/api/versioning?sdk=http) to learn more.

- `"anthropic-beta": optional array of AnthropicBeta`

  Although the header is typed as optional, this endpoint is in beta, so requests must include `agent-memory-2026-07-22` or `managed-agents-2026-04-01` in it.

  - `string`

  - `"computer-use-2024-10-22"`

  - `"computer-use-2025-01-24"`

  - `"output-128k-2025-02-19"`

  - `"mcp-client-2025-04-04"`

  - `"mcp-client-2025-11-20"`

  - `"dev-full-thinking-2025-05-14"`

  - `"interleaved-thinking-2025-05-14"`

  - `"code-execution-2025-05-22"`

  - `"context-1m-2025-08-07"`

  - `"context-management-2025-06-27"`

  - `"model-context-window-exceeded-2025-08-26"`

  - `"fast-mode-2026-02-01"`

  - `"output-300k-2026-03-24"`

  - `"user-profiles-2026-03-24"`

  - `"user-profiles-2026-08-18"`

  - `"user-profiles-2026-09-04"`

  - `"advisor-tool-2026-03-01"`

  - `"managed-agents-2026-04-01"`

  - `"dreaming-2026-04-21"`

  - `"thinking-token-count-2026-05-13"`

  - `"server-side-fallback-2026-06-01"`

  - `"server-side-fallback-2026-07-01"`

  - `"fallback-credit-2026-06-01"`

  - `"fallback-credit-2026-07-01"`

  - `"agent-memory-2026-07-22"`

  - `"mid-conversation-tool-changes-2026-07-01"`

  - `"compact-2026-01-12"`

  - `"computer-use-2025-11-24"`

  - `"mcp-tunnels-2026-06-22"`

  - `"structured-outputs-2025-11-13"`

  - `"task-budgets-2026-03-13"`

  - `"thinking-display-updates-2026-08-18"`

  - `"mid-conversation-output-config-2026-07-01"`

  - `"thinking-binding-controls-2026-08-01"`

  - `"mid-conversation-system-clear-at-2026-08-21"`

  - `"compact-2026-09-04"`

  - `"inline-tools-2026-09-15"`

  - `"mcp-client-2026-09-15"`

  - `"ce-plugins-2026-09-01"`

  - `"spend-limit-reads-2026-09-26"`

  - `"telemetry-destinations-2026-08-11"`

  - `"webhooks-2026-10-07"`

  - `"admin-user-sign-out-2026-10-08"`

  - `"message-threads-2026-08-12"`

  - `"analytics-usage-cost-2026-08-24"`

  - `"experimental-claude-tag-2026-10-21"`

  - `"admin-ip-allowlist-2026-10-22"`

  - `"ce-claude-code-managed-settings-2026-10-06"`

  - `"ce-connectors-2026-09-16"`

  - `"ce-project-tags-2026-10-09"`

  - `"efs-2026-10-01"`

  - `"google-managed-data-controls-2026-09-01"`

  - `"mcp-client-2026-11-21"`

  - `"platform-efs-attestation-2026-11-05"`

  - `"resumption-2026-10-08"`

  - `"thinking-display-titles-2026-12-01"`

  - `"user-profiles-billing-2026-10-01"`

- `"anthropic-workspace-id": optional string`

  Selects the Workspace for this request. The value is a Workspace ID (for example, `wrkspc_011CZkZaBF1tNoB5wlCeusgy`).

  The header is needed only for credentials that can act on more than one Workspace. A credential that belongs to a specific Workspace can omit it; if it is sent, it must match that Workspace.
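
The header rules above can be sketched as a small wrapper that always sends a beta value and adds the Workspace header only when one is given. The helpers `memory_store_headers` and `retrieve_memory_store` are hypothetical, defaulting to `agent-memory-2026-07-22` is an assumption, and `-H @-` (read headers from standard input) assumes curl 7.55.0 or later.

```bash
# Hypothetical helper: print request headers, one per line.
# $1: beta value (assumption: empty means agent-memory-2026-07-22)
# $2: Workspace ID (empty means the header is omitted)
memory_store_headers() {
  printf 'anthropic-version: %s\n' '2026-10-21'
  printf 'anthropic-beta: %s\n' "${1:-agent-memory-2026-07-22}"
  if [ -n "${2:-}" ]; then
    printf 'anthropic-workspace-id: %s\n' "$2"
  fi
}

# Hypothetical wrapper: $1 store ID, $2 beta value, $3 Workspace ID.
# Assumption: curl 7.55.0 or later, which accepts -H @- for stdin.
retrieve_memory_store() {
  memory_store_headers "${2:-}" "${3:-}" |
    curl -H @- \
      -H "Authorization: Bearer $ANTHROPIC_API_KEY" \
      "https://api.anthropic.com/v1/memory_stores/$1"
}

# Print the headers for a credential that spans several Workspaces.
memory_store_headers managed-agents-2026-04-01 wrkspc_011CZkZaBF1tNoB5wlCeusgy
```

With a Workspace-scoped credential, `retrieve_memory_store "$MEMORY_STORE_ID"` is enough, because the Workspace header is left out.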

## Returns

- `BetaManagedAgentsMemoryStore object`

  A `memory_store`: a named container for agent memories, scoped to a workspace. Attach a store to a session via `resources[]` to mount it as a directory the agent can read and write.

  - `type: "memory_store"`

  - `id: string`

    The unique ID of the memory store (`memstore_...`). Use it to attach the store to a session.

  - `archived_at: string or null`

    When the memory store was archived, in RFC 3339 format, or `null` if it hasn't been archived.

    Archiving can't be undone. You can't attach an archived store to new sessions, create or update its memories, or update the store itself. You can still read and delete its memories, redact their versions, and delete the store.

    See the [memory guide](https://platform.claude.com/docs/en/managed-agents/memory?sdk=http#archive-a-store) to learn more about archiving.

    format: date-time

  - `created_at: string`

    When the memory store was created, in RFC 3339 format.

    format: date-time

  - `description: string`

    Free-text description of what the store contains, up to 1,024 characters. It is included in the agent's system prompt when the store is attached, so write it with the agent as the reader. Empty string when unset.

  - `metadata: map[string]`

    Key-value pairs for your own use, such as the end user that the store belongs to.

    A store has at most 16 pairs. Keys are 1 to 64 characters long, and values are at most 512 characters long. You can't filter lists by metadata.

  - `name: string`

    Human-readable name for the store, 1 to 255 characters long. The store's mount-path slug under `/mnt/memory/` is derived from this name.

  - `updated_at: string`

    When the memory store was last changed, in RFC 3339 format.

    This timestamp updates when the store's `name`, `description`, or `metadata` changes, and when the store is archived. Changes to the store's memories don't update it.

    format: date-time
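
The archiving rules and the per-pair `metadata` limits above can be mirrored as local checks. This is a sketch only: the helpers `allowed_when_archived` and `metadata_pair_ok` and the operation labels such as `read_memory` are hypothetical names, not API values.

```bash
# Hypothetical helper: succeed if an operation still works on an archived store.
# The labels are illustrative names, not API values.
allowed_when_archived() {
  case "$1" in
    read_memory|delete_memory|redact_version|delete_store) return 0 ;;
    # Covers attach, create_memory, update_memory, update_store, and unknown labels.
    *) return 1 ;;
  esac
}

# Hypothetical helper: check one metadata key ($1) and value ($2).
metadata_pair_ok() {
  [ "${#1}" -ge 1 ] && [ "${#1}" -le 64 ] && [ "${#2}" -le 512 ]
}

for op in read_memory update_memory delete_store attach; do
  if allowed_when_archived "$op"; then
    echo "$op: allowed"
  else
    echo "$op: blocked"
  fi
done
```

Unknown labels are treated as blocked, which errs on the safe side. The 16-pair limit applies to the whole map, so it needs a separate count.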

## Example

```bash
# Expects MEMORY_STORE_ID and ANTHROPIC_API_KEY to be set in the environment.
curl "https://api.anthropic.com/v1/memory_stores/$MEMORY_STORE_ID" \
    -H 'anthropic-version: 2026-10-21' \
    -H 'anthropic-beta: agent-memory-2026-07-22' \
    -H "Authorization: Bearer $ANTHROPIC_API_KEY"
```

### Response (200)

```json
{
  "id": "id",
  "archived_at": "2019-12-27T18:11:19.117Z",
  "created_at": "2019-12-27T18:11:19.117Z",
  "description": "description",
  "metadata": {
    "foo": "string"
  },
  "name": "name",
  "type": "memory_store",
  "updated_at": "2019-12-27T18:11:19.117Z"
}
```
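
One likely use of this response is checking `archived_at` before attaching the store to a new session. A minimal sketch, assuming the key and its value appear on the same line of the response; the helper `can_attach` and the sample IDs are hypothetical.

```bash
# Hypothetical helper: read a retrieve response on stdin and succeed only
# when archived_at is null.
# Assumption: the key and its value are on the same line.
can_attach() {
  grep -Eq '"archived_at"[[:space:]]*:[[:space:]]*null'
}

# Placeholder responses, trimmed to the fields the check needs.
active='{"id": "memstore_active", "archived_at": null}'
archived='{"id": "memstore_old", "archived_at": "2019-12-27T18:11:19.117Z"}'

for body in "$active" "$archived"; do
  if printf '%s\n' "$body" | can_attach; then
    echo "attachable"
  else
    echo "not attachable"
  fi
done
```

Matching on `null` means a body with no `archived_at` field, such as an error response, is also reported as not attachable. A JSON parser is the sturdier choice once you need more than one field.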

## Example (Claude Platform on AWS)

```bash
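# --aws-sigv4 signs the request with AWS Signature Version 4 (curl 7.75.0 or later).
# x-amz-security-token carries the session token for temporary AWS credentials.
curl "https://aws-external-anthropic.$AWS_REGION.api.aws/v1/memory_stores/$MEMORY_STORE_ID" \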
    -H 'anthropic-version: 2026-10-21' \
    -H 'anthropic-beta: agent-memory-2026-07-22' \
    --aws-sigv4 "aws:amz:$AWS_REGION:aws-external-anthropic" \
    --user "$AWS_ACCESS_KEY_ID:$AWS_SECRET_ACCESS_KEY" \
    -H "x-amz-security-token: $AWS_SESSION_TOKEN" \
    -H "anthropic-workspace-id: $ANTHROPIC_AWS_WORKSPACE_ID"
```

## Example (Google Cloud, Anthropic managed)

```bash
# Authenticates with an access token from Application Default Credentials.
curl "https://claude.googleapis.com/v1/projects/$ANTHROPIC_GOOGLE_CLOUD_PROJECT/locations/global/workspaces/$ANTHROPIC_GOOGLE_CLOUD_WORKSPACE_ID/invoke/v1/memory_stores/$MEMORY_STORE_ID" \
    -H 'anthropic-version: 2026-10-21' \
    -H 'anthropic-beta: agent-memory-2026-07-22' \
    -H "Authorization: Bearer $(gcloud auth application-default print-access-token)"
```