---
title: Retrieve a Memory Version (Amazon Bedrock)
url: https://platform.claude.com/docs/en/api/beta/bedrock/memory_stores/memory_versions/retrieve
---

# Retrieve a Memory Version (Amazon Bedrock)

**GET** `/anthropic/v1/memory_stores/{memory_store_id}/memory_versions/{memory_version_id}`

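Retrieve a single version of a memory by ID. The response describes the change, identifies who made it, and by default includes the memory's content as of that version.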

## Path parameters

- `memory_store_id: string`

  The ID of the memory store that holds the version (`memstore_...`).

- `memory_version_id: string`

  The ID of the memory version to retrieve (`memver_...`).
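
Both IDs are interpolated into the URL path, so a client may want to reject malformed values before signing a request. This is a minimal sketch, assuming the path parameters follow the same patterns as the `memory_store_id` and `id` response fields. The helper name `version_url` is hypothetical, and `us-east-1` is only a placeholder region.

```bash
# Hypothetical helper: print the retrieve URL, or fail if either ID is malformed.
version_url() {
  local region="$1" store_id="$2" version_id="$3"

  # Assumption: path IDs use the same patterns as the response fields.
  if ! printf '%s\n' "$store_id" | grep -Eq '^memstore_(local_)?[0-9A-Za-z]{24}$'; then
    echo "invalid memory_store_id: $store_id" >&2
    return 1
  fi
  if ! printf '%s\n' "$version_id" | grep -Eq '^memver_(local_)?[0-9A-Za-z]{24}$'; then
    echo "invalid memory_version_id: $version_id" >&2
    return 1
  fi

  printf 'https://bedrock.%s.amazonaws.com/anthropic/v1/memory_stores/%s/memory_versions/%s\n' \
    "$region" "$store_id" "$version_id"
}

# us-east-1 is a placeholder region.
version_url us-east-1 memstore_01Wf3kQ8tZxB2mVr7HcJ4aNd memver_011CZkZBJq5dWxk9fVLNcPht
```

The prefix check also catches swapped arguments and a memory ID (`mem_...`) passed where a version ID (`memver_...`) is expected.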

## Query parameters

- `view: optional BetaManagedAgentsMemoryView`

  Controls whether a `memory` or `memory_version` in the response includes its `content`. Defaults to `full` on retrieve operations such as this one, and to `basic` on list, create, and update operations.

  With `full`, list operations return at most 20 items per page.

  - `"basic"`

    Return the object with `content` set to `null`. The `content_size_bytes` and `content_sha256` fields remain populated (unless the version is redacted or records a deletion), so sync clients can detect changes without fetching content.

  - `"full"`

    Return the object with `content` populated. On list endpoints, `view=full` caps `limit` at 20.
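
A sync client can compare a local copy against the two fields that `view=basic` returns. This is a minimal sketch, assuming the local file holds the memory's exact UTF-8 bytes and that GNU `sha256sum` is available (`shasum -a 256` is a common substitute on macOS). The helper name `matches_version` and the `abc` sample are illustrative only.

```bash
# Hypothetical helper: succeed if a local file matches a version's
# content_size_bytes and content_sha256 values.
matches_version() {
  local file="$1" want_size="$2" want_sha="$3" size sha

  # Compare sizes first: a mismatch avoids hashing the file at all.
  size=$(wc -c < "$file" | tr -d ' ')
  [ "$size" = "$want_size" ] || return 1

  # Assumption: sha256sum is installed; it prints lowercase hex, like the API.
  sha=$(sha256sum < "$file" | cut -d ' ' -f 1)
  [ "$sha" = "$want_sha" ]
}

# Sample data: the 3-byte string "abc" and its SHA-256 digest.
tmp=$(mktemp)
printf 'abc' > "$tmp"
if matches_version "$tmp" 3 ba7816bf8f01cfea414140de5dae2223b00361a396177a9cb410ff61f20015ad; then
  echo unchanged
else
  echo changed
fi
rm -f "$tmp"
```

Only when the check fails does the client need a second request with `view=full`. Deleted and redacted versions have `null` size and hash, so handle those cases before comparing.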

## Headers

- `"anthropic-version": optional string`

  The version of the Claude API you want to use.

  Read more about [versioning and our version history](https://platform.claude.com/docs/en/api/versioning?sdk=http).

- `"anthropic-beta": optional array of AnthropicBeta`

  Although the header is typed as optional, this endpoint is in beta, so requests must include `managed-agents-2026-04-01` in it.

  - `string`

  - `"computer-use-2024-10-22"`

  - `"computer-use-2025-01-24"`

  - `"output-128k-2025-02-19"`

  - `"mcp-client-2025-04-04"`

  - `"mcp-client-2025-11-20"`

  - `"dev-full-thinking-2025-05-14"`

  - `"interleaved-thinking-2025-05-14"`

  - `"code-execution-2025-05-22"`

  - `"context-1m-2025-08-07"`

  - `"context-management-2025-06-27"`

  - `"model-context-window-exceeded-2025-08-26"`

  - `"fast-mode-2026-02-01"`

  - `"output-300k-2026-03-24"`

  - `"user-profiles-2026-03-24"`

  - `"user-profiles-2026-08-18"`

  - `"user-profiles-2026-09-04"`

  - `"advisor-tool-2026-03-01"`

  - `"managed-agents-2026-04-01"`

  - `"dreaming-2026-04-21"`

  - `"thinking-token-count-2026-05-13"`

  - `"server-side-fallback-2026-06-01"`

  - `"server-side-fallback-2026-07-01"`

  - `"fallback-credit-2026-06-01"`

  - `"fallback-credit-2026-07-01"`

  - `"agent-memory-2026-07-22"`

  - `"mid-conversation-tool-changes-2026-07-01"`

  - `"compact-2026-01-12"`

  - `"computer-use-2025-11-24"`

  - `"mcp-tunnels-2026-06-22"`

  - `"structured-outputs-2025-11-13"`

  - `"task-budgets-2026-03-13"`

  - `"thinking-display-updates-2026-08-18"`

  - `"mid-conversation-output-config-2026-07-01"`

  - `"thinking-binding-controls-2026-08-01"`

  - `"mid-conversation-system-clear-at-2026-08-21"`

  - `"compact-2026-09-04"`

  - `"inline-tools-2026-09-15"`

  - `"mcp-client-2026-09-15"`

  - `"ce-plugins-2026-09-01"`

  - `"spend-limit-reads-2026-09-26"`

  - `"telemetry-destinations-2026-08-11"`

  - `"webhooks-2026-10-07"`

  - `"admin-user-sign-out-2026-10-08"`

  - `"message-threads-2026-08-12"`

  - `"analytics-usage-cost-2026-08-24"`

  - `"experimental-claude-tag-2026-10-21"`

  - `"admin-ip-allowlist-2026-10-22"`

  - `"ce-claude-code-managed-settings-2026-10-06"`

  - `"ce-connectors-2026-09-16"`

  - `"ce-project-tags-2026-10-09"`

  - `"efs-2026-10-01"`

  - `"google-managed-data-controls-2026-09-01"`

  - `"mcp-client-2026-11-21"`

  - `"platform-efs-attestation-2026-11-05"`

  - `"resumption-2026-10-08"`

  - `"thinking-display-titles-2026-12-01"`

  - `"user-profiles-billing-2026-10-01"`
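
Because the header is an array, a request may need to send the required beta alongside others. This is a minimal sketch that sends multiple values as one comma-separated header. The helper name `beta_header` is hypothetical, and the extra value in the example is picked from the list only for illustration; this endpoint is not documented to need it.

```bash
# Hypothetical helper: print an anthropic-beta header that always contains
# the required beta, followed by any extra betas without duplicates.
beta_header() {
  local value='managed-agents-2026-04-01' beta
  for beta in "$@"; do
    case ",$value," in
      *",$beta,"*) ;;                # already present, skip it
      *) value="$value,$beta" ;;     # values are comma-separated
    esac
  done
  printf 'anthropic-beta: %s\n' "$value"
}

beta_header context-management-2025-06-27
# anthropic-beta: managed-agents-2026-04-01,context-management-2025-06-27
```

Pass the result to `curl` as `-H "$(beta_header)"`.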

## Returns

- `BetaManagedAgentsBedrockMemoryVersion object`

  One entry in a memory's history on Amazon Bedrock, recording a single change and who made it.

  Every change to a memory adds one version, whether the change came through the API or through a memory tool. Retrieving a redacted version succeeds, but `content`, `path`, `content_size_bytes`, and `content_sha256` are `null`. Check `redacted_at` to determine whether a version was redacted.

  - `type: "memory_version"`

  - `id: string`

    Unique identifier for this version (a `memver_...` value).

    pattern: `^memver_(local_)?[0-9A-Za-z]{24}$`

  - `content: string or null`

    The memory's UTF-8 text content as of this version. `null` when `view=basic`, when `operation` is `deleted`, or when redacted.

  - `content_sha256: string or null`

    Lowercase hex SHA-256 digest of `content` as of this version (64 characters). `null` when `operation` is `deleted` or when redacted.

  - `content_size_bytes: number or null`

    Size of `content` in bytes as of this version. `null` when `operation` is `deleted` or when redacted.

    format: int32

  - `created_at: string`

    When this version was written.

    format: date-time

  - `created_by: BetaManagedAgentsBedrockMemoryActor`

    Who made this change to the memory. Redacting the version doesn't change this field.

    - `BetaManagedAgentsBedrockSessionActor object`

      A write that an agent made through a memory tool.

      - `type: "session_actor"`

      - `session_id: string`

        ID of the session (`sesn_...`).

      - `session_thread_id: string`

        ID of the thread whose agent made the call (`sthr_...`).

        pattern: `^sthr_(local_)?01[1-9A-HJ-NP-Za-km-z]{22}$`

      - `tool_use_id: string`

        The `id` of the call's `agent.tool_use` event (`sevt_...`).

        pattern: `^sevt_(local_)?01[1-9A-HJ-NP-Za-km-z]{22}$`

    - `BetaManagedAgentsPersonActor object`

      A person who signed in through an identity provider.

      - `type: "person_actor"`

      - `issuer: string`

        The person's identity provider.

        maxLength: 512

      - `subject: string`

        The person's subject identifier at that identity provider.

        maxLength: 1024

    - `BetaManagedAgentsRoleActor object`

      An IAM role.

      - `type: "role_actor"`

      - `arn: string`

        The IAM role's ARN.

        maxLength: 768

      - `role_id: string`

        The IAM role's unique ID.

        maxLength: 128

    - `BetaManagedAgentsIAMUserActor object`

      An IAM user.

      - `type: "iam_user_actor"`

      - `arn: string`

        The IAM user's ARN at the time of the request. Renaming the user changes its ARN but not its ID.

        maxLength: 768

      - `iam_user_id: string`

        The IAM user's unique ID.

        maxLength: 128

    - `BetaManagedAgentsRootUserActor object`

      The root user of an AWS account.

      - `type: "root_user_actor"`

      - `arn: string`

        The root user's ARN.

        maxLength: 768

  - `memory_id: string`

    The ID of the memory that this version belongs to (`mem_...`). It stays valid as a filter after the memory is deleted.

    pattern: `^mem_(local_)?[0-9A-Za-z]{24}$`

  - `memory_store_id: string`

    The ID of the memory store that this version belongs to (`memstore_...`).

    pattern: `^memstore_(local_)?[0-9A-Za-z]{24}$`

  - `operation: BetaManagedAgentsMemoryVersionOperation`

    The kind of change this version records: `created`, `modified`, or `deleted`.

    - `"created"`

      The memory was created. This is the first version in any memory's lineage.

    - `"modified"`

      The memory's `content`, `path`, or both were changed by an update. Writes the agent makes through the filesystem mount also appear as `modified`.

    - `"deleted"`

      The memory was deleted. The `content`, `content_size_bytes`, and `content_sha256` fields are `null` on this version. The preceding version, while it is retained, records the deleted content's size and hash.

  - `path: string or null`

    The memory's path at the time of this write. `null` when redacted.

  - `redacted_at: string or null`

    When the version was redacted, or `null` if it hasn't been.

    format: date-time

  - `redacted_by: BetaManagedAgentsCallerIdentity or null`

    The caller that redacted this version, or `null` if it has not been redacted. This is never a session, because no memory tool can redact a version.

    - `BetaManagedAgentsPersonActor object`

      A person who signed in through an identity provider.

    - `BetaManagedAgentsRoleActor object`

      An IAM role.

    - `BetaManagedAgentsIAMUserActor object`

      An IAM user.

    - `BetaManagedAgentsRootUserActor object`

      The root user of an AWS account.
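
A `null` `content` has three possible causes: redaction, deletion, or `view=basic`. This is a minimal sketch of telling them apart, assuming the caller passes `redacted_at` as the literal string `null` when it is unset (as `jq -r` prints it). The helper name `content_state` and its output labels are hypothetical.

```bash
# Hypothetical helper: report whether a version's content is present and, if not, why.
# Usage: content_state OPERATION REDACTED_AT [VIEW]
content_state() {
  local operation="$1" redacted_at="$2" view="${3:-full}"  # retrieve defaults to full

  if [ "$redacted_at" != null ]; then
    echo redacted    # content, path, size, and hash are all null
  elif [ "$operation" = deleted ]; then
    echo deleted     # content, size, and hash are null; path is kept
  elif [ "$view" = basic ]; then
    echo omitted     # only content is null; size and hash are populated
  else
    echo available
  fi
}

content_state created null basic
# omitted
```

Only the `omitted` case is worth retrying with `view=full`; for the other two, `content` stays `null` under either view.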

## Example

```bash
curl https://bedrock.$AWS_REGION.amazonaws.com/anthropic/v1/memory_stores/$MEMORY_STORE_ID/memory_versions/$MEMORY_VERSION_ID \
    -H 'anthropic-version: 2026-10-21' \
    -H 'anthropic-beta: managed-agents-2026-04-01' \
    --aws-sigv4 "aws:amz:$AWS_REGION:bedrock" \
    --user "$AWS_ACCESS_KEY_ID:$AWS_SECRET_ACCESS_KEY" \
    -H "x-amz-security-token: $AWS_SESSION_TOKEN"
```
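
The request above always sends a session token, which only temporary AWS credentials have. This is a minimal sketch of a reusable wrapper that adds the token only when it is set and takes the view as an argument. It assumes curl 7.75.0 or later (for `--aws-sigv4`) and the same environment variables; the function name `get_memory_version` is hypothetical.

```bash
# Hypothetical helper. Usage: get_memory_version STORE_ID VERSION_ID [basic|full]
get_memory_version() {
  local store_id="$1" version_id="$2" view="${3:-full}"

  # Reuse the positional parameters as curl's argument list.
  # --fail makes curl exit non-zero on HTTP 400 and above.
  set -- --silent --show-error --fail \
    -H 'anthropic-version: 2026-10-21' \
    -H 'anthropic-beta: managed-agents-2026-04-01' \
    --aws-sigv4 "aws:amz:$AWS_REGION:bedrock" \
    --user "$AWS_ACCESS_KEY_ID:$AWS_SECRET_ACCESS_KEY"

  # Send the session token only when temporary credentials provide one.
  if [ -n "${AWS_SESSION_TOKEN:-}" ]; then
    set -- "$@" -H "x-amz-security-token: $AWS_SESSION_TOKEN"
  fi

  curl "$@" "https://bedrock.$AWS_REGION.amazonaws.com/anthropic/v1/memory_stores/$store_id/memory_versions/$version_id?view=$view"
}
```

Call it as `get_memory_version "$MEMORY_STORE_ID" "$MEMORY_VERSION_ID" basic`.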

### Response (200)

```json
{
  "id": "memver_011CZkZBJq5dWxk9fVLNcPht",
  "content": null,
  "content_sha256": "ba7936d94c84d948a2232088f78228f175df6a8353b2d5bc9228eee5794a0024",
  "content_size_bytes": 28,
  "created_at": "2026-03-15T10:00:00Z",
  "created_by": {
    "session_id": "sesn_011CZkZAtmR3yMPDzynEDxu7",
    "session_thread_id": "sthr_011CZkZVWa6oJjw1rgXZpnBt",
    "tool_use_id": "sevt_011CZkZHLu7fYzm1hXNPeRjv",
    "type": "session_actor"
  },
  "memory_id": "mem_011CZkZ9X2dpNyB6YbtxvB6e",
  "memory_store_id": "memstore_01Wf3kQ8tZxB2mVr7HcJ4aNd",
  "operation": "created",
  "path": "/preferences/formatting.md",
  "redacted_at": null,
  "redacted_by": null,
  "type": "memory_version"
}
```
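
The fields inside `created_by` depend on its `type`, so a consumer has to branch on it before reading them. This is a minimal sketch, assuming `jq` is installed; the helper name `describe_author`, its output wording, and the file name `version.json` are hypothetical.

```bash
# Hypothetical helper: read a memory version as JSON on stdin and print
# a one-line description of who made the change. Assumes jq is installed.
describe_author() {
  jq -r '.created_by
    | if .type == "session_actor" then "session \(.session_id), tool call \(.tool_use_id)"
      elif .type == "person_actor" then "person \(.subject) at \(.issuer)"
      elif .type == "role_actor" then "IAM role \(.role_id)"
      elif .type == "iam_user_actor" then "IAM user \(.iam_user_id)"
      elif .type == "root_user_actor" then "root user \(.arn)"
      else "unknown actor type \(.type)"
      end'
}
```

Run it as `describe_author < version.json`. It reports `iam_user_id` rather than `arn` for IAM users because the ID survives a rename, and the final branch keeps the script working if it meets an actor type it does not recognize.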