---
title: Retrieve a Memory Version
url: https://platform.claude.com/docs/en/api/beta/memory_stores/memory_versions/retrieve
---

# Retrieve a Memory Version

See the [Amazon Bedrock version](/docs/en/api/http/beta/bedrock/memory_stores/memory_versions/retrieve.md) of this page.

**GET** `/v1/memory_stores/{memory_store_id}/memory_versions/{memory_version_id}`

Retrieves a single memory version from a memory store by its ID.

## Path parameters

- `memory_store_id: string`

  The ID of the memory store that holds the version (`memstore_...`).

- `memory_version_id: string`

  The ID of the memory version to retrieve (`memver_...`).
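
The two path parameters are easy to swap, so a script can check their documented prefixes before sending a request. This is a minimal sketch: `memory_version_url` is a hypothetical helper, the IDs are placeholders, and the prefix check only catches obvious mistakes (it does not confirm that an ID exists).

```bash
# Hypothetical helper: build the request URL from the two path parameters.
memory_version_url() {
  store_id=$1
  version_id=$2

  # Reject a store ID that lacks the memstore_ prefix.
  case $store_id in
    memstore_?*) ;;
    *) echo "expected a memstore_ ID, got: $store_id" >&2; return 1 ;;
  esac

  # Reject a version ID that lacks the memver_ prefix.
  case $version_id in
    memver_?*) ;;
    *) echo "expected a memver_ ID, got: $version_id" >&2; return 1 ;;
  esac

  printf 'https://api.anthropic.com/v1/memory_stores/%s/memory_versions/%s\n' \
    "$store_id" "$version_id"
}

# Placeholder IDs, for illustration only.
memory_version_url memstore_example memver_example
# https://api.anthropic.com/v1/memory_stores/memstore_example/memory_versions/memver_example
```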

## Query parameters

- `view: optional BetaManagedAgentsMemoryView`

  Whether a `memory` or `memory_version` in the response includes its `content`. Defaults to `full` on retrieve operations and to `basic` on list, create, and update operations.

  With `full`, list operations return at most 20 items per page.

  - `"basic"`

    Return the object with `content` set to `null`. The `content_size_bytes` and `content_sha256` fields remain populated, so sync clients can diff without fetching content.

  - `"full"`

    Return the object with `content` populated. On list endpoints, `view=full` caps `limit` at 20.
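
A sync client can compare the `content_sha256` from a `basic` response against a local copy and request `full` only when they differ. This is a minimal sketch, assuming `sha256sum` is installed and the digest has already been extracted from the response (with JSON `null` passed as the string `null`). `sync_action` is a hypothetical helper, not part of the API.

```bash
# Hypothetical helper: print "fetch" if a view=full request is needed, else "skip".
sync_action() {
  file=$1
  remote_sha256=$2

  # A null digest means the version is redacted or deleted: no content to fetch.
  if [ "$remote_sha256" = "null" ]; then
    echo skip
    return 0
  fi

  # No local copy yet, so the content must be fetched.
  if [ ! -f "$file" ]; then
    echo fetch
    return 0
  fi

  # sha256sum prints lowercase hex, the same form as content_sha256.
  local_sha256=$(sha256sum < "$file" | cut -d ' ' -f 1)
  if [ "$local_sha256" = "$remote_sha256" ]; then
    echo skip
  else
    echo fetch
  fi
}

# Example: a local copy containing "hello" compared with the SHA-256 of "hello".
copy=$(mktemp)
printf 'hello' > "$copy"
sync_action "$copy" 2cf24dba5fb0a30e26e83b2ac5b9e29e1b161e5c1fa7425e73043362938b9824
# skip
rm -f "$copy"
```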

## Headers

- `"anthropic-version": optional string`

  The version of the Claude API you want to use.

  See [API versioning](https://platform.claude.com/docs/en/api/versioning?sdk=http) for details and the version history.

- `"anthropic-beta": optional array of AnthropicBeta`

  Although this header is marked optional, this endpoint is in beta, so requests must send `agent-memory-2026-07-22` or `managed-agents-2026-04-01` in it.

  - `string`

  - `"computer-use-2024-10-22"`

  - `"computer-use-2025-01-24"`

  - `"output-128k-2025-02-19"`

  - `"mcp-client-2025-04-04"`

  - `"mcp-client-2025-11-20"`

  - `"dev-full-thinking-2025-05-14"`

  - `"interleaved-thinking-2025-05-14"`

  - `"code-execution-2025-05-22"`

  - `"context-1m-2025-08-07"`

  - `"context-management-2025-06-27"`

  - `"model-context-window-exceeded-2025-08-26"`

  - `"fast-mode-2026-02-01"`

  - `"output-300k-2026-03-24"`

  - `"user-profiles-2026-03-24"`

  - `"user-profiles-2026-08-18"`

  - `"user-profiles-2026-09-04"`

  - `"advisor-tool-2026-03-01"`

  - `"managed-agents-2026-04-01"`

  - `"dreaming-2026-04-21"`

  - `"thinking-token-count-2026-05-13"`

  - `"server-side-fallback-2026-06-01"`

  - `"server-side-fallback-2026-07-01"`

  - `"fallback-credit-2026-06-01"`

  - `"fallback-credit-2026-07-01"`

  - `"agent-memory-2026-07-22"`

  - `"mid-conversation-tool-changes-2026-07-01"`

  - `"compact-2026-01-12"`

  - `"computer-use-2025-11-24"`

  - `"mcp-tunnels-2026-06-22"`

  - `"structured-outputs-2025-11-13"`

  - `"task-budgets-2026-03-13"`

  - `"thinking-display-updates-2026-08-18"`

  - `"mid-conversation-output-config-2026-07-01"`

  - `"thinking-binding-controls-2026-08-01"`

  - `"mid-conversation-system-clear-at-2026-08-21"`

  - `"compact-2026-09-04"`

  - `"inline-tools-2026-09-15"`

  - `"mcp-client-2026-09-15"`

  - `"ce-plugins-2026-09-01"`

  - `"spend-limit-reads-2026-09-26"`

  - `"telemetry-destinations-2026-08-11"`

  - `"webhooks-2026-10-07"`

  - `"admin-user-sign-out-2026-10-08"`

  - `"message-threads-2026-08-12"`

  - `"analytics-usage-cost-2026-08-24"`

  - `"experimental-claude-tag-2026-10-21"`

  - `"admin-ip-allowlist-2026-10-22"`

  - `"ce-claude-code-managed-settings-2026-10-06"`

  - `"ce-connectors-2026-09-16"`

  - `"ce-project-tags-2026-10-09"`

  - `"efs-2026-10-01"`

  - `"google-managed-data-controls-2026-09-01"`

  - `"mcp-client-2026-11-21"`

  - `"platform-efs-attestation-2026-11-05"`

  - `"resumption-2026-10-08"`

  - `"thinking-display-titles-2026-12-01"`

  - `"user-profiles-billing-2026-10-01"`

- `"anthropic-workspace-id": optional string`

  Optional header to select the Workspace for this request. The value is a Workspace ID (for example, `wrkspc_011CZkZaBF1tNoB5wlCeusgy`).

  Only needed for credentials that can act on more than one Workspace. A credential that belongs to a specific Workspace may omit it; if sent, it must match that Workspace.
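
The header rules above can be sketched as a small function that always sends one of the required beta values and adds the Workspace header only when a Workspace ID is given. `memory_headers` is a hypothetical helper, and the `anthropic-version` value is copied from the examples on this page.

```bash
# Hypothetical helper: print one request header per line.
memory_headers() {
  workspace_id=${1:-}

  printf 'anthropic-version: %s\n' '2026-10-21'
  # One of the two beta values this endpoint accepts.
  printf 'anthropic-beta: %s\n' 'agent-memory-2026-07-22'

  # Only needed for credentials that can act on more than one Workspace.
  if [ -n "$workspace_id" ]; then
    printf 'anthropic-workspace-id: %s\n' "$workspace_id"
  fi
}

memory_headers wrkspc_011CZkZaBF1tNoB5wlCeusgy
# anthropic-version: 2026-10-21
# anthropic-beta: agent-memory-2026-07-22
# anthropic-workspace-id: wrkspc_011CZkZaBF1tNoB5wlCeusgy
```

curl 7.55.0 and later can read headers from standard input with `-H @-`, so the output can be piped straight into a request. Authentication headers are left out here and still need to be added.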

## Returns

- `BetaManagedAgentsMemoryVersion object`

  One entry in a memory's history, recording a single change and who made it.

  Every change to a memory adds one version. Once a version is written, only redaction can change it. Versions belong to the memory store and persist after the memory is deleted. Each version is retained for at least the version retention period after it was written, unless the store itself is deleted.

  Retrieving a redacted version succeeds, with `content`, `path`, `content_size_bytes`, and `content_sha256` set to `null`. Check `redacted_at` to find out whether a version was redacted.

  See the [memory guide](https://platform.claude.com/docs/en/managed-agents/memory?sdk=http#audit-memory-changes) to learn more about memory versions.

  - `type: "memory_version"`

  - `id: string`

    Unique identifier for this version (a `memver_...` value).

  - `created_at: string`

    When this version was written, in RFC 3339 format.

    format: date-time

  - `memory_id: string`

    The ID of the memory that this version belongs to (`mem_...`).

    The ID stays valid after the memory is deleted. Pass it as `memory_id` to [List Memory Versions](https://platform.claude.com/docs/en/api/beta/memory_stores/memory_versions/list?sdk=http) to get the memory's retained versions, including its `deleted` version while the lineage is retained.

  - `memory_store_id: string`

    ID of the memory store this version belongs to (a `memstore_...` value).

  - `operation: BetaManagedAgentsMemoryVersionOperation`

    The kind of mutation this version records: `created`, `modified`, or `deleted`.

    - `"created"`

      The memory was created. This is the first version in any memory's lineage.

    - `"modified"`

      The memory's `content`, `path`, or both were changed by an update. Writes that the agent makes through the filesystem mount also appear as `modified`.

    - `"deleted"`

      The memory was deleted. The `content`, `content_size_bytes`, and `content_sha256` fields are `null` on this version. The preceding version, while it is retained, records the deleted content's size and hash.

  - `content: optional string or null`

    The memory's UTF-8 text content as of this version. `null` when `view=basic`, when `operation` is `deleted`, or when `redacted_at` is set.

  - `content_sha256: optional string or null`

    Lowercase hex SHA-256 digest of `content` as of this version (64 characters). `null` when `redacted_at` is set or `operation` is `deleted`. Populated regardless of `view` otherwise.

  - `content_size_bytes: optional number or null`

    Size of `content` in bytes as of this version. `null` when `redacted_at` is set or `operation` is `deleted`. Populated regardless of `view` otherwise.

    format: int32

  - `created_by: optional BetaManagedAgentsActor`

    Who made this change to the memory, or `null` if the author wasn't recorded.

    Redacting the version doesn't change this field. A `session_actor` here is an agent that wrote through the store's mounted filesystem at `/mnt/memory/`. The version doesn't record the API key that created that session, so `created_by` identifies who made the change, not who is ultimately responsible for it.

    You can [retrieve the session](https://platform.claude.com/docs/en/api/beta/sessions/retrieve?sdk=http) to learn more about where the change came from.

    - `BetaManagedAgentsSessionActor object`

      An agent acting during a session, for example through the session's mounted filesystem. It names the session itself, not the user or API key that started the session.

      - `type: "session_actor"`

      - `session_id: string`

        ID of the session (a `sesn_...` value). Look up the session via [Retrieve a session](https://platform.claude.com/docs/en/api/beta/sessions/retrieve?sdk=http) for further provenance.

        minLength: 1

    - `BetaManagedAgentsAPIActor object`

      A direct caller of the public API, identified by the API key that authenticated the request.

      - `type: "api_actor"`

      - `api_key_id: string`

        ID of the API key (an `apikey_...` value). This identifies the key, not the secret.

        minLength: 1

    - `BetaManagedAgentsUserActor object`

      A human user, for example acting through the Anthropic Console.

      - `type: "user_actor"`

      - `user_id: string`

        ID of the user (a `user_...` value).

        minLength: 1

    - `BetaManagedAgentsServiceAccountActor object`

      A workload authenticated as a service account, for example via Workload Identity Federation.

      - `type: "service_account_actor"`

      - `service_account_id: string`

        ID of the service account (a `svac_...` value).

        minLength: 1

  - `path: optional string or null`

    The memory's path at the time of this write. `null` if and only if `redacted_at` is set.

  - `redacted_at: optional string or null`

    When the version was redacted, in RFC 3339 format, or `null` if it hasn't been redacted.

    When set, `content`, `path`, `content_size_bytes`, and `content_sha256` are `null`.

    See the [memory guide](https://platform.claude.com/docs/en/managed-agents/memory?sdk=http#redact-a-version) to learn more about redaction.

    format: date-time

  - `redacted_by: optional BetaManagedAgentsActor`

    Who redacted this version, or `null` if it has not been redacted. In practice, this is always an `api_actor`, `user_actor`, or `service_account_actor`, because agents cannot redact versions.
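
The fields above give three reasons for a `null` `content`, and each actor `type` stores its ID in a different field. This is a minimal sketch of both lookups, assuming the values have already been extracted from the response (with JSON `null` passed as the string `null`). `content_state`, `actor_id_field`, and the state labels they print are hypothetical names, not part of the API.

```bash
# Hypothetical helper: explain whether content is present and, if not, why.
content_state() {
  operation=$1
  redacted_at=$2
  view=$3

  if [ "$redacted_at" != "null" ]; then
    echo redacted   # content, path, size, and hash are all null
  elif [ "$operation" = "deleted" ]; then
    echo deleted    # content, size, and hash are null; path is still set
  elif [ "$view" = "basic" ]; then
    echo omitted    # only content is null; retry with view=full
  else
    echo available
  fi
}

# Hypothetical helper: name the field that holds an actor's ID.
actor_id_field() {
  case $1 in
    session_actor)         echo session_id ;;
    api_actor)             echo api_key_id ;;
    user_actor)            echo user_id ;;
    service_account_actor) echo service_account_id ;;
    *) echo "unknown actor type: $1" >&2; return 1 ;;
  esac
}

content_state modified null basic
# omitted
actor_id_field api_actor
# api_key_id
```

Checking `view` last matters: for a redacted or deleted version, retrying with `view=full` still returns `content` as `null`.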

## Example

```bash
curl "https://api.anthropic.com/v1/memory_stores/$MEMORY_STORE_ID/memory_versions/$MEMORY_VERSION_ID" \
    -H 'anthropic-version: 2026-10-21' \
    -H 'anthropic-beta: agent-memory-2026-07-22' \
    -H "Authorization: Bearer $ANTHROPIC_API_KEY"
```
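
For scripts, the same request can be wrapped so that it accepts a `view` value and exits with a non-zero status on an HTTP error. This is a minimal sketch: `get_memory_version` is a hypothetical helper that reuses the headers from the request above.

```bash
# Hypothetical helper: retrieve a version, defaulting to view=full.
get_memory_version() {
  store_id=$1
  version_id=$2
  view=${3:-full}

  # --fail makes curl exit non-zero on HTTP status 400 or higher.
  curl --fail --silent --show-error \
    "https://api.anthropic.com/v1/memory_stores/$store_id/memory_versions/$version_id?view=$view" \
    -H 'anthropic-version: 2026-10-21' \
    -H 'anthropic-beta: agent-memory-2026-07-22' \
    -H "Authorization: Bearer ${ANTHROPIC_API_KEY:?set ANTHROPIC_API_KEY}"
}

# Usage (metadata only, content set to null):
#   get_memory_version "$MEMORY_STORE_ID" "$MEMORY_VERSION_ID" basic
```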

### Response (200)

```json
{
  "id": "id",
  "created_at": "2019-12-27T18:11:19.117Z",
  "memory_id": "memory_id",
  "memory_store_id": "memory_store_id",
  "operation": "created",
  "type": "memory_version",
  "content": "content",
  "content_sha256": "content_sha256",
  "content_size_bytes": 0,
  "created_by": {
    "session_id": "x",
    "type": "session_actor"
  },
  "path": "path",
  "redacted_at": "2019-12-27T18:11:19.117Z",
  "redacted_by": {
    "session_id": "x",
    "type": "session_actor"
  }
}
```
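
After saving `content` from a `full` response to a file, a client can check it against `content_size_bytes` and `content_sha256`. This is a minimal sketch, assuming `sha256sum` is installed and the file holds exactly the UTF-8 bytes of `content`. `verify_content` is a hypothetical helper.

```bash
# Hypothetical helper: print "ok" if the file matches the reported size and hash.
verify_content() {
  file=$1
  expected_size=$2
  expected_sha256=$3

  # wc -c counts bytes, not characters, matching content_size_bytes.
  actual_size=$(wc -c < "$file" | tr -d ' ')
  if [ "$actual_size" != "$expected_size" ]; then
    echo "size mismatch"
    return 1
  fi

  actual_sha256=$(sha256sum < "$file" | cut -d ' ' -f 1)
  if [ "$actual_sha256" != "$expected_sha256" ]; then
    echo "hash mismatch"
    return 1
  fi

  echo ok
}

# Example: "hello" is 5 bytes, and this is its SHA-256 digest.
saved=$(mktemp)
printf 'hello' > "$saved"
verify_content "$saved" 5 2cf24dba5fb0a30e26e83b2ac5b9e29e1b161e5c1fa7425e73043362938b9824
# ok
rm -f "$saved"
```

An extra trailing newline changes both the size and the hash. If you extract `content` with `jq`, the `-j` flag writes the raw string without appending one.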

## Example (Claude Platform on AWS)

```bash
curl "https://aws-external-anthropic.$AWS_REGION.api.aws/v1/memory_stores/$MEMORY_STORE_ID/memory_versions/$MEMORY_VERSION_ID" \
    -H 'anthropic-version: 2026-10-21' \
    -H 'anthropic-beta: agent-memory-2026-07-22' \
    --aws-sigv4 "aws:amz:$AWS_REGION:aws-external-anthropic" \
    --user "$AWS_ACCESS_KEY_ID:$AWS_SECRET_ACCESS_KEY" \
    -H "x-amz-security-token: $AWS_SESSION_TOKEN" \
    -H "anthropic-workspace-id: $ANTHROPIC_AWS_WORKSPACE_ID"
```

## Example (Google Cloud, Anthropic managed)

```bash
curl "https://claude.googleapis.com/v1/projects/$ANTHROPIC_GOOGLE_CLOUD_PROJECT/locations/global/workspaces/$ANTHROPIC_GOOGLE_CLOUD_WORKSPACE_ID/invoke/v1/memory_stores/$MEMORY_STORE_ID/memory_versions/$MEMORY_VERSION_ID" \
    -H 'anthropic-version: 2026-10-21' \
    -H 'anthropic-beta: agent-memory-2026-07-22' \
    -H "Authorization: Bearer $(gcloud auth application-default print-access-token)"
```