---
title: Retrieve a Message Batch
url: https://platform.claude.com/docs/en/api/beta/messages/batches/retrieve
---

# Retrieve a Message Batch

**GET** `/v1/messages/batches/{message_batch_id}`

This endpoint is idempotent and can be used to poll for Message Batch completion. To access the results of a Message Batch, make a request to the URL in the response's `results_url` field.

Learn more about the Message Batches API in our [user guide](https://platform.claude.com/docs/en/build-with-claude/batch-processing?sdk=http).
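
Polling can be sketched as a loop that retrieves the batch until `processing_status` is `"ended"` and then prints `results_url`. This is a minimal sketch: the `wait_for_batch` helper is hypothetical, the 60-second default interval is an assumption, and the `sed` expressions are a lightweight stand-in for a JSON parser.

```bash
# Hypothetical helper: poll a batch until it ends, then print its results_url.
# Usage: wait_for_batch <message_batch_id> [seconds_between_polls]
wait_for_batch() {
  local batch_id="$1"
  local interval="${2:-60}"  # assumption: 60 seconds between polls
  local body batch_status
  while true; do
    # Stop polling if the request fails (network error or HTTP 400 and above).
    body=$(curl -sS --fail "https://api.anthropic.com/v1/messages/batches/$batch_id" \
        -H 'anthropic-version: 2026-10-21' \
        -H "Authorization: Bearer $ANTHROPIC_API_KEY") || return 1
    batch_status=$(printf '%s\n' "$body" | sed -n 's/.*"processing_status": *"\([^"]*\)".*/\1/p')
    if [ "$batch_status" = "ended" ]; then
      # Prints nothing if results_url is null.
      printf '%s\n' "$body" | sed -n 's/.*"results_url": *"\([^"]*\)".*/\1/p'
      return 0
    fi
    sleep "$interval"
  done
}
```

For example, `results_url=$(wait_for_batch "$MESSAGE_BATCH_ID" 30)` checks every 30 seconds. The loop keeps waiting while the status is `"canceling"`, because `results_url` is specified only once processing ends.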

## Path parameters

- `message_batch_id: string`

  ID of the Message Batch.

## Headers

- `"anthropic-version": optional string`

  The version of the Claude API you want to use.

  Read more about [versioning and our version history](https://platform.claude.com/docs/en/api/versioning?sdk=http).

- `"anthropic-beta": optional array of AnthropicBeta`

  Optional header to specify the beta version(s) you want to use.

  - `string`

  - `"computer-use-2024-10-22"`

  - `"computer-use-2025-01-24"`

  - `"output-128k-2025-02-19"`

  - `"mcp-client-2025-04-04"`

  - `"mcp-client-2025-11-20"`

  - `"dev-full-thinking-2025-05-14"`

  - `"interleaved-thinking-2025-05-14"`

  - `"code-execution-2025-05-22"`

  - `"context-1m-2025-08-07"`

  - `"context-management-2025-06-27"`

  - `"model-context-window-exceeded-2025-08-26"`

  - `"fast-mode-2026-02-01"`

  - `"output-300k-2026-03-24"`

  - `"user-profiles-2026-03-24"`

  - `"user-profiles-2026-08-18"`

  - `"user-profiles-2026-09-04"`

  - `"advisor-tool-2026-03-01"`

  - `"managed-agents-2026-04-01"`

  - `"dreaming-2026-04-21"`

  - `"thinking-token-count-2026-05-13"`

  - `"server-side-fallback-2026-06-01"`

  - `"server-side-fallback-2026-07-01"`

  - `"fallback-credit-2026-06-01"`

  - `"fallback-credit-2026-07-01"`

  - `"agent-memory-2026-07-22"`

  - `"mid-conversation-tool-changes-2026-07-01"`

  - `"compact-2026-01-12"`

  - `"computer-use-2025-11-24"`

  - `"mcp-tunnels-2026-06-22"`

  - `"structured-outputs-2025-11-13"`

  - `"task-budgets-2026-03-13"`

  - `"thinking-display-updates-2026-08-18"`

  - `"mid-conversation-output-config-2026-07-01"`

  - `"thinking-binding-controls-2026-08-01"`

  - `"mid-conversation-system-clear-at-2026-08-21"`

  - `"compact-2026-09-04"`

  - `"inline-tools-2026-09-15"`

  - `"mcp-client-2026-09-15"`

  - `"ce-plugins-2026-09-01"`

  - `"spend-limit-reads-2026-09-26"`

  - `"telemetry-destinations-2026-08-11"`

  - `"webhooks-2026-10-07"`

  - `"admin-user-sign-out-2026-10-08"`

  - `"message-threads-2026-08-12"`

  - `"analytics-usage-cost-2026-08-24"`

  - `"experimental-claude-tag-2026-10-21"`

  - `"admin-ip-allowlist-2026-10-22"`

  - `"ce-claude-code-managed-settings-2026-10-06"`

  - `"ce-connectors-2026-09-16"`

  - `"ce-project-tags-2026-10-09"`

  - `"efs-2026-10-01"`

  - `"google-managed-data-controls-2026-09-01"`

  - `"mcp-client-2026-11-21"`

  - `"platform-efs-attestation-2026-11-05"`

  - `"resumption-2026-10-08"`

  - `"thinking-display-titles-2026-12-01"`

  - `"user-profiles-billing-2026-10-01"`

- `"anthropic-workspace-id": optional string`

  Optional header to select the Workspace for this request. The value is a Workspace ID (for example, `wrkspc_011CZkZaBF1tNoB5wlCeusgy`).

  Needed only for credentials that can act on more than one Workspace. Requests made with a credential that belongs to a specific Workspace may omit this header; if it is sent, its value must match that Workspace.
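
The optional headers above can be combined in one request. A minimal sketch follows, assuming that multiple beta values are sent as a comma-separated list in a single `anthropic-beta` header; the `retrieve_batch_in_workspace` helper is hypothetical.

```bash
# Hypothetical helper: retrieve a batch in a given Workspace, with optional betas.
# Usage: retrieve_batch_in_workspace <message_batch_id> <workspace_id> [beta ...]
retrieve_batch_in_workspace() {
  local batch_id="$1"
  local workspace_id="$2"
  shift 2
  local betas
  # Assumption: beta values are joined with commas in one header.
  betas=$(IFS=,; printf '%s' "$*")
  # The anthropic-beta header is added only when at least one beta was passed.
  curl -sS "https://api.anthropic.com/v1/messages/batches/$batch_id" \
      -H 'anthropic-version: 2026-10-21' \
      -H "Authorization: Bearer $ANTHROPIC_API_KEY" \
      -H "anthropic-workspace-id: $workspace_id" \
      ${betas:+-H "anthropic-beta: $betas"}
}
```

For example, `retrieve_batch_in_workspace "$MESSAGE_BATCH_ID" wrkspc_011CZkZaBF1tNoB5wlCeusgy` sends the Workspace header with no beta header.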

## Returns

- `BetaMessageBatch object`

  - `type: "message_batch"`

    Object type.

    For Message Batches, this is always `"message_batch"`.

    default: message_batch

  - `id: string`

    Unique object identifier.

    The format and length of IDs may change over time.

  - `archived_at: string or null`

    RFC 3339 datetime string representing the time at which the Message Batch was archived and its results became unavailable.

    format: date-time

  - `cancel_initiated_at: string or null`

    RFC 3339 datetime string representing the time at which cancellation was initiated for the Message Batch. Specified only if cancellation was initiated.

    format: date-time

  - `created_at: string`

    RFC 3339 datetime string representing the time at which the Message Batch was created.

    format: date-time

  - `ended_at: string or null`

    RFC 3339 datetime string representing the time at which processing for the Message Batch ended. Specified only once processing ends.

    Processing ends when every request in a Message Batch has succeeded, errored, been canceled, or expired.

    format: date-time

  - `expires_at: string`

    RFC 3339 datetime string representing the time at which the Message Batch will expire and end processing, which is 24 hours after creation.

    format: date-time

  - `processing_status: "in_progress" or "canceling" or "ended"`

    Processing status of the Message Batch.

    - `"in_progress"`

    - `"canceling"`

    - `"ended"`

  - `request_counts: BetaMessageBatchRequestCounts`

    Tallies requests within the Message Batch, categorized by their status.

    Requests start as `processing` and move to one of the other statuses only once processing of the entire batch ends. The sum of all values always matches the total number of requests in the batch.

    - `canceled: number`

      Number of requests in the Message Batch that have been canceled.

      This is zero until processing of the entire Message Batch has ended.

      default: 0

    - `errored: number`

      Number of requests in the Message Batch that encountered an error.

      This is zero until processing of the entire Message Batch has ended.

      default: 0

    - `expired: number`

      Number of requests in the Message Batch that have expired.

      This is zero until processing of the entire Message Batch has ended.

      default: 0

    - `processing: number`

      Number of requests in the Message Batch that are processing.

      default: 0

    - `succeeded: number`

      Number of requests in the Message Batch that have completed successfully.

      This is zero until processing of the entire Message Batch has ended.

      default: 0

  - `results_url: string or null`

    URL to a `.jsonl` file containing the results of the Message Batch requests. Specified only once processing ends.

    Results in the file are not guaranteed to be in the same order as requests. Use the `custom_id` field to match results to requests.
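
Because results can arrive in any order, look them up by `custom_id` rather than by line position. A minimal sketch, assuming `results_url` accepts the same version and authorization headers as this endpoint and that each line of the file holds one result; both helper names are hypothetical.

```bash
# Hypothetical helper: save the .jsonl results file.
# Usage: download_batch_results <results_url> <output_file>
download_batch_results() {
  # Assumption: results_url takes the same headers as the retrieve request.
  curl -sS --fail "$1" \
      -H 'anthropic-version: 2026-10-21' \
      -H "Authorization: Bearer $ANTHROPIC_API_KEY" \
      -o "$2"
}

# Hypothetical helper: print the result line for one custom_id.
# Usage: find_batch_result <results_file> <custom_id>
find_batch_result() {
  # Fixed-string match, with or without a space after the colon. The closing
  # quote keeps an ID such as "req-1" from also matching "req-10".
  grep -F -e "\"custom_id\":\"$2\"" -e "\"custom_id\": \"$2\"" "$1"
}
```

A text match is enough for spot checks; when processing a whole file, a JSON parser that reads the top-level `custom_id` is safer.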

## Errors

Each code below is the value of `error.details.error_code` in the response body.

Any method can also return the general [HTTP errors](https://platform.claude.com/docs/en/api/errors?sdk=http).

- `claude_code_key_creator_not_member` (HTTP status 400)

  The API key belongs to the Claude Code workspace, and the user who created it is no longer a member of the organization or of that workspace.

- `organization_on_hold` (HTTP status 400)

  Anthropic has disabled the organization for trust and safety reasons. An organization disabled for any other reason, such as billing, does not get this code. `appeal_url`, when present, is where the organization can appeal.
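
Both codes above share HTTP status 400, so a client has to read `error.details.error_code` to tell them apart. A minimal sketch, assuming `error_code` appears at most once in the body; the `explain_batch_error` helper and its messages are hypothetical.

```bash
# Hypothetical helper: read an error response body on stdin and describe it.
explain_batch_error() {
  local code
  # Assumption: "error_code" appears at most once in the body.
  code=$(sed -n 's/.*"error_code": *"\([^"]*\)".*/\1/p')
  case "$code" in
    claude_code_key_creator_not_member)
      echo "The key's creator is no longer a member of the organization or workspace." ;;
    organization_on_hold)
      echo "The organization is on hold; check appeal_url if present." ;;
    *)
      echo "No endpoint-specific code; see the general HTTP errors." ;;
  esac
}
```

When piping a failed `curl` response into this helper, leave out `--fail`, which suppresses the response body on HTTP errors.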

## Example

```bash
# Requires MESSAGE_BATCH_ID and ANTHROPIC_API_KEY to be set.
curl "https://api.anthropic.com/v1/messages/batches/$MESSAGE_BATCH_ID" \
    -H 'anthropic-version: 2026-10-21' \
    -H "Authorization: Bearer $ANTHROPIC_API_KEY"
```

### Response (200)

```json
{
  "id": "msgbatch_013Zva2CMHLNnXjNJJKqJ2EF",
  "archived_at": "2024-08-20T18:37:24.100435Z",
  "cancel_initiated_at": "2024-08-20T18:37:24.100435Z",
  "created_at": "2024-08-20T18:37:24.100435Z",
  "ended_at": "2024-08-20T18:37:24.100435Z",
  "expires_at": "2024-08-20T18:37:24.100435Z",
  "processing_status": "in_progress",
  "request_counts": {
    "canceled": 10,
    "errored": 30,
    "expired": 10,
    "processing": 100,
    "succeeded": 50
  },
  "results_url": "https://api.anthropic.com/v1/messages/batches/msgbatch_013Zva2CMHLNnXjNJJKqJ2EF/results",
  "type": "message_batch"
}
```
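
The values in `request_counts` always sum to the number of requests in the batch, so the total can be recovered from any response. A minimal sketch, assuming the five count keys appear only inside `request_counts`; the `total_requests` helper is hypothetical.

```bash
# Hypothetical helper: read a Message Batch object on stdin and print the
# sum of its request_counts values.
total_requests() {
  # Assumption: these five keys appear only inside request_counts.
  grep -oE '"(canceled|errored|expired|processing|succeeded)": *[0-9]+' |
    awk -F: '{ total += $2 } END { print total + 0 }'
}
```

For the sample response above, the helper prints `200`.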

## Example (Claude Platform on AWS)

```bash
# Signs the request with AWS Signature Version 4 using the credentials in the environment.
curl "https://aws-external-anthropic.$AWS_REGION.api.aws/v1/messages/batches/$MESSAGE_BATCH_ID" \
    -H 'anthropic-version: 2026-10-21' \
    --aws-sigv4 "aws:amz:$AWS_REGION:aws-external-anthropic" \
    --user "$AWS_ACCESS_KEY_ID:$AWS_SECRET_ACCESS_KEY" \
    -H "x-amz-security-token: $AWS_SESSION_TOKEN" \
    -H "anthropic-workspace-id: $ANTHROPIC_AWS_WORKSPACE_ID"
```

## Example (Google Cloud, Anthropic managed)

```bash
# Authenticates with an access token from gcloud Application Default Credentials.
curl "https://claude.googleapis.com/v1/projects/$ANTHROPIC_GOOGLE_CLOUD_PROJECT/locations/global/workspaces/$ANTHROPIC_GOOGLE_CLOUD_WORKSPACE_ID/invoke/v1/messages/batches/$MESSAGE_BATCH_ID" \
    -H 'anthropic-version: 2026-10-21' \
    -H "Authorization: Bearer $(gcloud auth application-default print-access-token)"
```