---
title: Retrieve a Telemetry Destination
url: https://platform.claude.com/docs/en/api/beta/organization/telemetry_destinations/retrieve
---

# Retrieve a Telemetry Destination

**GET** `/v1/organizations/telemetry_destinations/{destination_id}`

Read a destination's configuration, state, and most recent delivery results.

See the [OpenTelemetry export guide](https://platform.claude.com/docs/en/manage-claude/opentelemetry/api?sdk=http#delivery-and-health) to learn how the API delivers spans and when it disables a destination.

## Path parameters

- `destination_id: string`

  ID of the destination (`tdst_...`).

## Headers

- `"anthropic-version": optional string`

  The version of the Claude API you want to use.

  See [versioning](https://platform.claude.com/docs/en/api/versioning?sdk=http) for details and the version history.

- `"anthropic-beta": optional array of AnthropicBeta`

  The beta version or versions you want to use.

  - `string`

  - `"computer-use-2024-10-22"`

  - `"computer-use-2025-01-24"`

  - `"output-128k-2025-02-19"`

  - `"mcp-client-2025-04-04"`

  - `"mcp-client-2025-11-20"`

  - `"dev-full-thinking-2025-05-14"`

  - `"interleaved-thinking-2025-05-14"`

  - `"code-execution-2025-05-22"`

  - `"context-1m-2025-08-07"`

  - `"context-management-2025-06-27"`

  - `"model-context-window-exceeded-2025-08-26"`

  - `"fast-mode-2026-02-01"`

  - `"output-300k-2026-03-24"`

  - `"user-profiles-2026-03-24"`

  - `"user-profiles-2026-08-18"`

  - `"user-profiles-2026-09-04"`

  - `"advisor-tool-2026-03-01"`

  - `"managed-agents-2026-04-01"`

  - `"dreaming-2026-04-21"`

  - `"thinking-token-count-2026-05-13"`

  - `"server-side-fallback-2026-06-01"`

  - `"server-side-fallback-2026-07-01"`

  - `"fallback-credit-2026-06-01"`

  - `"fallback-credit-2026-07-01"`

  - `"agent-memory-2026-07-22"`

  - `"mid-conversation-tool-changes-2026-07-01"`

  - `"compact-2026-01-12"`

  - `"computer-use-2025-11-24"`

  - `"mcp-tunnels-2026-06-22"`

  - `"structured-outputs-2025-11-13"`

  - `"task-budgets-2026-03-13"`

  - `"thinking-display-updates-2026-08-18"`

  - `"mid-conversation-output-config-2026-07-01"`

  - `"thinking-binding-controls-2026-08-01"`

  - `"mid-conversation-system-clear-at-2026-08-21"`

  - `"compact-2026-09-04"`

  - `"inline-tools-2026-09-15"`

  - `"mcp-client-2026-09-15"`

  - `"ce-plugins-2026-09-01"`

  - `"spend-limit-reads-2026-09-26"`

  - `"telemetry-destinations-2026-08-11"`

  - `"webhooks-2026-10-07"`

  - `"admin-user-sign-out-2026-10-08"`

  - `"message-threads-2026-08-12"`

  - `"analytics-usage-cost-2026-08-24"`

  - `"experimental-claude-tag-2026-10-21"`

  - `"admin-ip-allowlist-2026-10-22"`

  - `"ce-claude-code-managed-settings-2026-10-06"`

  - `"ce-connectors-2026-09-16"`

  - `"ce-project-tags-2026-10-09"`

  - `"efs-2026-10-01"`

  - `"google-managed-data-controls-2026-09-01"`

  - `"mcp-client-2026-11-21"`

  - `"platform-efs-attestation-2026-11-05"`

  - `"resumption-2026-10-08"`

  - `"thinking-display-titles-2026-12-01"`

  - `"user-profiles-billing-2026-10-01"`
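
A minimal sketch of sending these headers with a request. It assumes that several beta values go into one comma-separated `anthropic-beta` header. Whether this endpoint needs `telemetry-destinations-2026-08-11` for your API version is not stated on this page, so that value is only an illustration. The helpers `join_betas` and `get_destination` are hypothetical.

```bash
# Hypothetical helper: join its arguments with commas.
# Assumption: the header accepts a comma-separated list of beta names.
join_betas() {
  local IFS=,
  printf '%s\n' "$*"
}

# Hypothetical helper: retrieve one destination.
# The first argument is the destination ID; the rest are beta names.
get_destination() {
  local id="$1"
  shift
  curl "https://api.anthropic.com/v1/organizations/telemetry_destinations/$id" \
      -H 'anthropic-version: 2026-10-21' \
      -H "anthropic-beta: $(join_betas "$@")" \
      -H "Authorization: Bearer $ANTHROPIC_API_KEY"
}

# Print a header value built from two names in the list; no request is sent.
join_betas telemetry-destinations-2026-08-11 webhooks-2026-10-07
```

To send the request, you could call `get_destination "$DESTINATION_ID" telemetry-destinations-2026-08-11`.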

## Returns

- `BetaTelemetryDestination object`

  An OpenTelemetry destination: an OTLP/HTTP endpoint, the request headers sent with every delivery to it, what the exported spans contain, and which workspaces it covers. A destination belongs to an organization. A workspace's spans go to every enabled destination that covers it.

  - `type: "telemetry_destination"`

  - `id: string`

    The unique ID of the destination (`tdst_...`).

  - `created_at: string`

    Time the destination was created.

    format: date-time

  - `delivery_health: BetaTelemetryDestinationDeliveryHealth`

    The most recent delivery results for this destination.

    - `traces: BetaTelemetryDestinationSignalDeliveryHealth`

      The most recent results of span deliveries to this destination.

      - `last_error: string or null`

        A message that describes the most recent failed delivery to the destination, or `null` if no delivery has failed yet.

        Examples are `temporary DNS failure`, `TLS failure`, `timeout`, `connection failure`, `invalid address`, `HTTP error (status 503)`, and `redirect (status 301)`. The message is `invalid address` both for a hostname that doesn't exist and for an address that isn't publicly routable. It never contains the endpoint's response body, a header value, a network address, or TLS details.

        `last_error` and `last_error_at` always change together. A later successful delivery doesn't clear them. If `last_success_at` is later than `last_error_at`, a delivery has succeeded since this failure.

        See the [OpenTelemetry export guide](https://platform.claude.com/docs/en/manage-claude/opentelemetry/api?sdk=http#delivery-errors) to learn the likely cause of each error.

      - `last_error_at: string or null`

        Time of the failure that `last_error` describes, or `null` if no delivery has failed yet. Changes together with `last_error`.

        format: date-time

      - `last_success_at: string or null`

        Time of the most recent successful delivery to the destination, or `null` if no delivery has succeeded yet.

        format: date-time

  - `display_name: string or null`

    Human-readable name for the destination, or `null` if none was set.

  - `endpoint_url: string`

    The base URL of the destination's OTLP/HTTP endpoint, exactly as registered.

    The API appends the per-signal path, such as `/v1/traces`, on delivery, unless `traces.endpoint_url` is set.

  - `header_names: array of string`

    Names of the registered request headers. Header values are write-only and are never returned.

  - `state: BetaTelemetryDestinationState`

    Whether the destination receives deliveries.

    - `BetaTelemetryDestinationStateEnabled object`

      The telemetry destination receives the spans of the workspaces that it covers.

      - `type: "enabled"`

    - `BetaTelemetryDestinationStateDisabled object`

      The API doesn't deliver anything to the telemetry destination.

      Spans produced while it is disabled aren't delivered later.

      - `type: "disabled"`

      - `reason: BetaTelemetryDestinationDisabledReason`

        Whether a caller or the API disabled the destination and, when the API did, why. Read-only.

        - `BetaTelemetryDestinationDisabledReasonCaller object`

          A caller disabled the destination with an update that set `state` to `disabled`.

          - `type: "caller"`

        - `BetaTelemetryDestinationDisabledReasonSustainedFailure object`

          The API disabled the destination because deliveries to it kept failing, with no success in between, for longer than a threshold. Anthropic configures the threshold, and it is not part of this contract. If the most recent failure was an invalid address, the reason is `invalid_address` instead.

          - `type: "sustained_failure"`

        - `BetaTelemetryDestinationDisabledReasonInvalidAddress object`

          The API disabled the destination because deliveries to it failed for longer than the `sustained_failure` threshold, and the most recent failure was an invalid address.

          An address is invalid when the DNS answer says that the endpoint's hostname doesn't exist or has no address, or when the address that the API would connect to is reserved or isn't publicly routable, for example a loopback, link-local, private-network, or cloud-metadata address. The API doesn't connect to such an address, and it retries the delivery a bounded number of times, as it does after a timeout. A DNS lookup that times out or ends in a server failure counts as a temporary DNS failure, not an invalid address.

          - `type: "invalid_address"`

        - `BetaTelemetryDestinationDisabledReasonRedirect object`

          The API disabled the destination because the endpoint answered a delivery with a 3xx status. The API never follows redirects, and a single 3xx response disables the destination immediately.

          - `type: "redirect"`

  - `traces: BetaTelemetryDestinationTraces`

    The destination's settings for the traces it receives.

    - `content_mode: BetaTelemetryDestinationContentMode`

      What the exported spans contain.

      - `"metadata_only"`

        The spans contain identifiers, timing, status, token counts, and similar metadata. They don't contain prompt text, completion text, or tool inputs and outputs.

      - `"content"`

        The spans contain the same metadata as `metadata_only`, plus message and tool content.

        An organization with a data-handling restriction, such as under HIPAA, can't choose this mode. The API exports only metadata for such an organization, even to a destination whose `content_mode` is already `content`.

    - `enabled: boolean`

      Whether the destination receives traces. When `enabled` is `false`, the destination keeps its other settings.

    - `endpoint_url: string or null`

      The full URL that the API posts traces to, exactly as registered, or `null` if the destination doesn't have one.

      When it is `null`, the API posts traces to the destination's `endpoint_url` with `/v1/traces` appended.

    - `max_content_bytes: number or null`

      The maximum number of bytes of content that one exported span can contain, or `null` if only the API's maximum applies.

      Content means model prompts and responses, and tool inputs and outputs. The API shortens longer content to this size before it delivers the span. A destination whose `content_mode` is `metadata_only` keeps this value, and the limit takes effect once `content_mode` is `content`.

      format: int32

  - `updated_at: string`

    Time of the last change to the destination's configuration or state. Changes to `delivery_health` don't affect `updated_at`.

    An update that sets a header value always changes `updated_at`, even when the header value is the same as before. Adding or removing a single workspace on the destination's list doesn't change `updated_at`, but an update that changes the list does.

    format: date-time

  - `workspaces: BetaTelemetryDestinationWorkspaces`

    Which of the organization's workspaces the destination covers.

    - `BetaTelemetryDestinationWorkspacesAll object`

      The destination covers every workspace of the organization, including the default workspace, archived workspaces, and workspaces created later. It has no workspace list.

      - `type: "all"`

    - `BetaTelemetryDestinationWorkspacesInclude object`

      The destination covers the workspaces on its list, and no others.

      - `type: "include"`

    - `BetaTelemetryDestinationWorkspacesExclude object`

      The destination covers every workspace of the organization except the workspaces on its list. A workspace created later is covered until it is added to the list.

      - `type: "exclude"`
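
The rule for where traces are posted can be sketched as follows. The `traces_url` helper and the `example.com` URLs are hypothetical, and an empty string stands in for a `null` `traces.endpoint_url`. This page doesn't say how a trailing slash on the base URL is handled, so the sketch assumes there is none.

```bash
# Hypothetical helper: print the URL that traces are posted to.
# $1 = endpoint_url, $2 = traces.endpoint_url (empty string for null).
traces_url() {
  local base="$1" override="${2:-}"
  if [ -n "$override" ]; then
    # A registered traces URL is used exactly as it is.
    printf '%s\n' "$override"
  else
    # Assumption: the base URL has no trailing slash.
    printf '%s/v1/traces\n' "$base"
  fi
}

traces_url https://otel.example.com ""
# https://otel.example.com/v1/traces
traces_url https://otel.example.com https://ingest.example.com/spans
# https://ingest.example.com/spans
```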
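
A sketch of which reason the API records when it disables a destination itself, based on the `reason` descriptions above. The `disable_reason` helper and its `none` result are hypothetical. Because the failure threshold is not part of the contract, the sketch takes a `yes` or `no` flag for whether it was exceeded, and it matches the `redirect (status 301)` message from the `last_error` examples.

```bash
# Hypothetical helper: print the reason type for an API-initiated disable.
# $1 = last_error message, $2 = yes if failures outlasted the threshold.
disable_reason() {
  local last_error="$1" past_threshold="$2"
  case "$last_error" in
    # Matches the "redirect (status 301)" example of last_error.
    # One redirect is enough, regardless of the threshold.
    redirect*) echo redirect; return ;;
  esac
  if [ "$past_threshold" != yes ]; then
    echo none               # hypothetical label: not disabled by the API
  elif [ "$last_error" = "invalid address" ]; then
    echo invalid_address
  else
    echo sustained_failure
  fi
}

disable_reason "redirect (status 301)" no     # redirect
disable_reason "timeout" no                   # none
disable_reason "invalid address" yes          # invalid_address
disable_reason "temporary DNS failure" yes    # sustained_failure
```

The `caller` reason is left out because it comes from an update, not from delivery results.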
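
The three `workspaces` types can be sketched as a coverage check. The schema above shows only `type`, so the sketch assumes you already have the workspace list and pass it as arguments. The `covers` helper and the workspace names are hypothetical.

```bash
# Hypothetical helper: print yes or no for whether a workspace is covered.
# $1 = workspaces.type, $2 = workspace, remaining arguments = the list
# (assumed to be obtained separately).
covers() {
  local mode="$1" workspace="$2" listed=no entry
  shift 2
  for entry in "$@"; do
    if [ "$entry" = "$workspace" ]; then listed=yes; fi
  done
  case "$mode" in
    all)     echo yes ;;        # every workspace, no list involved
    include) echo "$listed" ;;  # only the listed workspaces
    exclude) if [ "$listed" = yes ]; then echo no; else echo yes; fi ;;
    *)       echo "unknown type: $mode" >&2; return 1 ;;
  esac
}

# Hypothetical workspace names.
covers all ws_new                     # yes
covers include ws_new ws_a ws_b       # no
covers exclude ws_new ws_a ws_b       # yes
```

A workspace created later is on no list yet, so `exclude` covers it and `include` doesn't.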

## Example

```bash
curl "https://api.anthropic.com/v1/organizations/telemetry_destinations/$DESTINATION_ID" \
    -H 'anthropic-version: 2026-10-21' \
    -H "Authorization: Bearer $ANTHROPIC_API_KEY"
```

### Response (200)

```json
{
  "id": "id",
  "created_at": "2019-12-27T18:11:19.117Z",
  "delivery_health": {
    "traces": {
      "last_error": "last_error",
      "last_error_at": "2019-12-27T18:11:19.117Z",
      "last_success_at": "2019-12-27T18:11:19.117Z"
    }
  },
  "display_name": "display_name",
  "endpoint_url": "endpoint_url",
  "header_names": [
    "string"
  ],
  "state": {
    "type": "enabled"
  },
  "traces": {
    "content_mode": "metadata_only",
    "enabled": true,
    "endpoint_url": "endpoint_url",
    "max_content_bytes": 0
  },
  "type": "telemetry_destination",
  "updated_at": "2019-12-27T18:11:19.117Z",
  "workspaces": {
    "type": "all"
  }
}
```
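
A successful delivery doesn't clear `last_error`, so a non-null error alone doesn't mean the destination is still failing. A minimal sketch of comparing the two `delivery_health.traces` timestamps instead: the `delivery_status` helper, its status labels, and the sample times are hypothetical, and an empty string stands in for `null`. It assumes both timestamps are in UTC with the same precision, so that string order matches time order.

```bash
# Hypothetical helper: summarize delivery health.
# $1 = last_error_at, $2 = last_success_at (empty string for null).
delivery_status() {
  local error_at="$1" success_at="$2"
  if [ -z "$error_at" ] && [ -z "$success_at" ]; then
    echo idle        # nothing has failed or succeeded yet
  elif [ -z "$error_at" ]; then
    echo healthy     # no delivery has failed yet
  # Assumption: same UTC format, so a string comparison orders the times.
  elif [ -n "$success_at" ] && [ "$success_at" \> "$error_at" ]; then
    echo recovered   # a delivery succeeded after the last failure
  else
    echo failing     # no success later than the last failure
  fi
}

delivery_status "" ""                                                  # idle
delivery_status 2026-01-01T10:00:00.000Z 2026-01-01T11:00:00.000Z      # recovered
delivery_status 2026-01-01T12:00:00.000Z 2026-01-01T11:00:00.000Z      # failing
```

If you have `jq`, a filter such as `jq -r '.delivery_health.traces.last_error_at // empty'` extracts an argument from the response and prints nothing for `null`.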

## Example (Claude Platform on AWS)

```bash
curl "https://aws-external-anthropic.$AWS_REGION.api.aws/v1/organizations/telemetry_destinations/$DESTINATION_ID" \
    -H 'anthropic-version: 2026-10-21' \
    --aws-sigv4 "aws:amz:$AWS_REGION:aws-external-anthropic" \
    --user "$AWS_ACCESS_KEY_ID:$AWS_SECRET_ACCESS_KEY" \
    -H "x-amz-security-token: $AWS_SESSION_TOKEN" \
    -H "anthropic-workspace-id: $ANTHROPIC_AWS_WORKSPACE_ID"
```

## Example (Google Cloud, Anthropic managed)

```bash
curl "https://claude.googleapis.com/v1/projects/$ANTHROPIC_GOOGLE_CLOUD_PROJECT/locations/global/claudeOrganization/invoke/v1/organizations/telemetry_destinations/$DESTINATION_ID" \
    -H 'anthropic-version: 2026-10-21' \
    -H "Authorization: Bearer $(gcloud auth application-default print-access-token)"
```