---
title: Retrieve a Vault
url: https://platform.claude.com/docs/en/api/beta/vaults/retrieve
---

# Retrieve a Vault

**GET** `/v1/vaults/{vault_id}`

Retrieves a single vault by its ID.

## Path parameters

- `vault_id: string`

  Unique identifier of the vault to retrieve.

## Headers

- `"anthropic-version": optional string`

  The version of the Claude API you want to use.

  Read more about [versioning and our version history](https://platform.claude.com/docs/en/api/versioning?sdk=http).

- `"anthropic-beta": optional array of AnthropicBeta`

  This endpoint is in beta: although the header is marked optional, requests must send `managed-agents-2026-04-01` in it.

  - `string`

  - `"computer-use-2024-10-22"`

  - `"computer-use-2025-01-24"`

  - `"output-128k-2025-02-19"`

  - `"mcp-client-2025-04-04"`

  - `"mcp-client-2025-11-20"`

  - `"dev-full-thinking-2025-05-14"`

  - `"interleaved-thinking-2025-05-14"`

  - `"code-execution-2025-05-22"`

  - `"context-1m-2025-08-07"`

  - `"context-management-2025-06-27"`

  - `"model-context-window-exceeded-2025-08-26"`

  - `"fast-mode-2026-02-01"`

  - `"output-300k-2026-03-24"`

  - `"user-profiles-2026-03-24"`

  - `"user-profiles-2026-08-18"`

  - `"user-profiles-2026-09-04"`

  - `"advisor-tool-2026-03-01"`

  - `"managed-agents-2026-04-01"`

  - `"dreaming-2026-04-21"`

  - `"thinking-token-count-2026-05-13"`

  - `"server-side-fallback-2026-06-01"`

  - `"server-side-fallback-2026-07-01"`

  - `"fallback-credit-2026-06-01"`

  - `"fallback-credit-2026-07-01"`

  - `"agent-memory-2026-07-22"`

  - `"mid-conversation-tool-changes-2026-07-01"`

  - `"compact-2026-01-12"`

  - `"computer-use-2025-11-24"`

  - `"mcp-tunnels-2026-06-22"`

  - `"structured-outputs-2025-11-13"`

  - `"task-budgets-2026-03-13"`

  - `"thinking-display-updates-2026-08-18"`

  - `"mid-conversation-output-config-2026-07-01"`

  - `"thinking-binding-controls-2026-08-01"`

  - `"mid-conversation-system-clear-at-2026-08-21"`

  - `"compact-2026-09-04"`

  - `"inline-tools-2026-09-15"`

  - `"mcp-client-2026-09-15"`

  - `"ce-plugins-2026-09-01"`

  - `"spend-limit-reads-2026-09-26"`

  - `"telemetry-destinations-2026-08-11"`

  - `"webhooks-2026-10-07"`

  - `"admin-user-sign-out-2026-10-08"`

  - `"message-threads-2026-08-12"`

  - `"analytics-usage-cost-2026-08-24"`

  - `"experimental-claude-tag-2026-10-21"`

  - `"admin-ip-allowlist-2026-10-22"`

  - `"ce-claude-code-managed-settings-2026-10-06"`

  - `"ce-connectors-2026-09-16"`

  - `"ce-project-tags-2026-10-09"`

  - `"efs-2026-10-01"`

  - `"google-managed-data-controls-2026-09-01"`

  - `"mcp-client-2026-11-21"`

  - `"platform-efs-attestation-2026-11-05"`

  - `"resumption-2026-10-08"`

  - `"thinking-display-titles-2026-12-01"`

  - `"user-profiles-billing-2026-10-01"`

- `"anthropic-workspace-id": optional string`

  Optional header to select the Workspace for this request. The value is a Workspace ID (for example, `wrkspc_011CZkZaBF1tNoB5wlCeusgy`).

  Only needed for credentials that can act on more than one Workspace. A credential that belongs to a specific Workspace may omit it; if sent, it must match that Workspace.
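
The header rules above can be sketched as a small shell function that always sends the required beta value and adds the Workspace header only when an ID is supplied. The name `vault_headers` is hypothetical, the version value is copied from the examples on this page, and authentication headers are left out because they differ by platform.

```bash
# vault_headers is a hypothetical helper, not part of any SDK or CLI.
# It prints one header per line; the optional argument is a Workspace ID.
vault_headers() {
  printf 'anthropic-version: %s\n' '2026-10-21'
  # Required while this endpoint is in beta.
  printf 'anthropic-beta: %s\n' 'managed-agents-2026-04-01'
  # Emit the Workspace header only when a non-empty ID was passed.
  if [ -n "${1:-}" ]; then
    printf 'anthropic-workspace-id: %s\n' "$1"
  fi
}

# Credential tied to one Workspace: the header may be omitted.
vault_headers

# Credential that can act on several Workspaces: select one explicitly.
vault_headers wrkspc_011CZkZaBF1tNoB5wlCeusgy
```

With curl 7.55.0 or later, the output can be piped into `curl -H @-`, which reads headers from standard input.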

## Returns

- `BetaManagedAgentsVault object`

  A vault that stores credentials for use by agents during sessions.

  - `type: "vault"`

  - `id: string`

    The unique ID of the vault (`vlt_...`).

  - `archived_at: string or null`

    When the vault was archived. Null if not archived.

    format: date-time

  - `created_at: string`

    When the vault was created, as an RFC 3339 timestamp.

    format: date-time

  - `display_name: string`

    Human-readable name for the vault.

  - `metadata: map[string]`

    Arbitrary key-value metadata attached to the vault.

  - `updated_at: string`

    When the vault was last updated, as an RFC 3339 timestamp.

    format: date-time
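
The object has no separate status field, so archival state has to be read from `archived_at`. A minimal sketch, assuming `jq` is installed; the function name `vault_summary` and the `active`/`archived` labels are hypothetical and not returned by the API.

```bash
# vault_summary is a hypothetical helper. It reads a vault object on stdin
# and prints id, display name, and status as tab-separated values.
# The "active" and "archived" labels are assumptions made for this sketch.
vault_summary() {
  jq -r '[
    .id,
    .display_name,
    (if .archived_at == null then "active" else "archived" end)
  ] | @tsv'
}

# Usage, where vault.json is a hypothetical file holding a saved response:
#   vault_summary < vault.json
```

For the sample response on this page, the three columns are `vlt_011CZkZDLs7fYzm1hXNPeRjv`, `Example vault`, and `active`.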

## Example

```bash
curl "https://api.anthropic.com/v1/vaults/$VAULT_ID" \
    -H 'anthropic-version: 2026-10-21' \
    -H 'anthropic-beta: managed-agents-2026-04-01' \
    -H "Authorization: Bearer $ANTHROPIC_API_KEY"
```

### Response (200)

```json
{
  "id": "vlt_011CZkZDLs7fYzm1hXNPeRjv",
  "archived_at": null,
  "created_at": "2026-03-15T10:00:00Z",
  "display_name": "Example vault",
  "metadata": {
    "environment": "production"
  },
  "type": "vault",
  "updated_at": "2026-03-15T10:00:00Z"
}
```
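
By default, curl exits with status 0 even when the server returns an HTTP error, which makes failures easy to miss in scripts. One way to wrap the request so that errors surface is sketched here. The name `retrieve_vault` is hypothetical, and the local `vlt_` prefix check is an assumption based on the ID format described under Returns.

```bash
# retrieve_vault is a hypothetical wrapper around the request above.
# It prints the vault JSON on success and returns non-zero on failure.
retrieve_vault() {
  # Assumption: vault IDs start with "vlt_"; reject anything else early.
  case "${1:-}" in
    vlt_*) ;;
    *) echo "expected a vault ID starting with vlt_" >&2; return 2 ;;
  esac

  # --fail makes curl exit with status 22 on HTTP 400 and above.
  # --silent --show-error hides the progress meter but keeps error messages.
  # ${VAR:?} aborts with an error if the API key is unset or empty.
  curl --fail --silent --show-error "https://api.anthropic.com/v1/vaults/$1" \
      -H 'anthropic-version: 2026-10-21' \
      -H 'anthropic-beta: managed-agents-2026-04-01' \
      -H "Authorization: Bearer ${ANTHROPIC_API_KEY:?}"
}

# Usage (sends a real request):
#   retrieve_vault "$VAULT_ID" > vault.json || echo "retrieval failed" >&2
```

`--fail` discards the response body on errors; curl 7.76.0 and later offer `--fail-with-body` if the error payload is needed.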

## Example (Claude Platform on AWS)

```bash
curl "https://aws-external-anthropic.$AWS_REGION.api.aws/v1/vaults/$VAULT_ID" \
    -H 'anthropic-version: 2026-10-21' \
    -H 'anthropic-beta: managed-agents-2026-04-01' \
    --aws-sigv4 "aws:amz:$AWS_REGION:aws-external-anthropic" \
    --user "$AWS_ACCESS_KEY_ID:$AWS_SECRET_ACCESS_KEY" \
    -H "x-amz-security-token: $AWS_SESSION_TOKEN" \
    -H "anthropic-workspace-id: $ANTHROPIC_AWS_WORKSPACE_ID"
```

## Example (Google Cloud, Anthropic managed)

```bash
curl "https://claude.googleapis.com/v1/projects/$ANTHROPIC_GOOGLE_CLOUD_PROJECT/locations/global/workspaces/$ANTHROPIC_GOOGLE_CLOUD_WORKSPACE_ID/invoke/v1/vaults/$VAULT_ID" \
    -H 'anthropic-version: 2026-10-21' \
    -H 'anthropic-beta: managed-agents-2026-04-01' \
    -H "Authorization: Bearer $(gcloud auth application-default print-access-token)"
```
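
All three examples end in the same `/v1/vaults/{vault_id}` path and differ in base URL and authentication. A minimal sketch that builds the URL for each platform, using the base URLs and environment variables from those examples; the name `vault_url` and the labels `anthropic`, `aws`, and `gcp` are hypothetical.

```bash
# vault_url is a hypothetical helper: vault_url PLATFORM VAULT_ID
# The platform labels are assumptions made for this sketch.
# ${VAR:?} aborts with an error if a required variable is unset or empty.
vault_url() {
  case "$1" in
    anthropic)
      base="https://api.anthropic.com" ;;
    aws)
      base="https://aws-external-anthropic.${AWS_REGION:?}.api.aws" ;;
    gcp)
      base="https://claude.googleapis.com/v1/projects/${ANTHROPIC_GOOGLE_CLOUD_PROJECT:?}"
      base="$base/locations/global/workspaces/${ANTHROPIC_GOOGLE_CLOUD_WORKSPACE_ID:?}/invoke" ;;
    *)
      echo "unknown platform: $1" >&2; return 1 ;;
  esac
  # The endpoint path is identical on every platform.
  printf '%s/v1/vaults/%s\n' "$base" "$2"
}

vault_url anthropic vlt_011CZkZDLs7fYzm1hXNPeRjv
# prints https://api.anthropic.com/v1/vaults/vlt_011CZkZDLs7fYzm1hXNPeRjv
```

The function covers only the URL; each platform still needs its own authentication flags and headers.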