---
title: Retrieve API Key (Admin API)
url: https://platform.claude.com/docs/en/api/beta/organization/api_keys/retrieve
---

# Retrieve API Key (Admin API)

**GET** `/v1/organizations/api_keys/{api_key_id}`

Retrieve information about a single API key in your organization, looked up by its ID. This Admin API endpoint requires an Admin API key, is intended for programmatic key management, and never returns the key's secret value. To view or create your own API keys, go to [API keys](https://platform.claude.com/keys/api-keys) in the Claude Console.

## Path parameters

- `api_key_id: string`

  ID of the API key.
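
The ID is substituted directly into the request path. Below is a minimal sketch of building that URL. The helper name `api_key_url` is hypothetical, and its check looks for the `apikey_` prefix that the ID has in the sample response on this page.

```bash
# Hypothetical helper: prints the endpoint URL for one API key ID.
api_key_url() {
  case "$1" in
    apikey_?*)
      printf 'https://api.anthropic.com/v1/organizations/api_keys/%s\n' "$1"
      return 0
      ;;
  esac
  # The argument is not echoed, in case a secret key was passed by mistake.
  echo "expected an API key ID starting with apikey_" >&2
  return 1
}

api_key_url apikey_01BcDeFgHjKmNpQrStUvWxYz
```

The check also stops a secret key value from ending up in a URL in place of the key's ID.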

## Headers

- `"anthropic-version": optional string`

  The version of the Claude API you want to use.

  Read more about [versioning and the version history](https://platform.claude.com/docs/en/api/versioning?sdk=http).
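
Because `anthropic-version` is optional, a script can send it only when a version is pinned. This is a minimal sketch: the helper name `request_headers` is hypothetical, and the `Authorization` header follows the curl example on this page.

```bash
# Hypothetical helper: prints one request header per line.
# Usage: request_headers [version]
request_headers() {
  # ANTHROPIC_API_KEY must hold an Admin API key for this endpoint.
  printf 'Authorization: Bearer %s\n' "$ANTHROPIC_API_KEY"
  # Emit the optional header only when a version argument is given.
  if [ -n "${1:-}" ]; then
    printf 'anthropic-version: %s\n' "$1"
  fi
}
```

curl 7.55.0 and later can read headers from standard input, for example `request_headers 2026-10-21 | curl -H @- "https://api.anthropic.com/v1/organizations/api_keys/$API_KEY_ID"`. This keeps the key out of curl's command-line arguments.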

## Returns

- `BetaAPIKey object`

  - `type: "api_key"`

    Object type.

    For API keys, this is always `"api_key"`.

    default: api_key

  - `id: string`

    ID of the API key.

  - `created_at: string`

    RFC 3339 datetime string indicating when the API key was created.

    format: date-time

  - `created_by: BetaAPIKeyCreatedBy or null`

    The ID and type of the actor that created the API key, or `null` when the creator is not recorded (legacy, workload-identity-federated, or system-created keys).

    - `type: "service_account" or "user"`

      Type of the actor that created the object.

      - `"service_account"`

      - `"user"`

    - `id: string`

      ID of the actor that created the object.

  - `expires_at: string or null`

    RFC 3339 datetime string indicating when the API key expires, or `null` if it never expires.

    format: date-time

  - `key_type: BetaAPIKeyType`

    Type of the API key.

    - `"user"` or `"service_account"`: acts as the User or Service Account given in `principal`.
    - `"legacy_workspace"`: has a Workspace and no `principal`.
    - `"legacy_admin"`: an Admin API key, which has no Workspace and no `principal`.

    No type will ever need more data, because `principal` and `scope` hold it.

    - `"legacy_admin"`

    - `"legacy_workspace"`

    - `"service_account"`

    - `"user"`

  - `name: string`

    Name of the API key.

  - `partial_key_hint: string or null`

    Partially redacted hint for the API key, such as `sk-ant-api03-R2D...igAA`.

  - `principal: BetaAPIKeyUserActor or BetaAPIKeyServiceAccountActor or null`

    The principal the API key acts as (a User or a Service Account), or `null` if the API key is not bound to a principal.

    - `BetaAPIKeyUserActor object`

      - `type: "user_actor"`

        Principal type. Always `"user_actor"` for a User.

        default: user_actor

      - `user_id: string`

        ID of the User the API key acts as.

    - `BetaAPIKeyServiceAccountActor object`

      - `type: "service_account_actor"`

        Principal type. Always `"service_account_actor"` for a Service Account.

        default: service_account_actor

      - `service_account_id: string`

        ID of the Service Account the API key acts as.

  - `scope: BetaAPIKeyOrganizationScope or BetaAPIKeyWorkspaceScope`

    Where the API key belongs. For a key in a Workspace, this is `{"type": "workspace", "workspace_id": "wrkspc_..."}`, with the Workspace's real ID even when it is the organization's default Workspace. For an Admin API key, or a principal-bound API key that has no Workspace, this is `{"type": "organization"}`.

    - `BetaAPIKeyOrganizationScope object`

      - `type: "organization"`

        Scope type. Always `"organization"`: the API key has no Workspace. Only a principal-bound API key or an Admin API key can have this scope.

        default: organization

    - `BetaAPIKeyWorkspaceScope object`

      - `type: "workspace"`

        Scope type. Always `"workspace"`: the API key belongs to one Workspace.

        default: workspace

      - `workspace_id: string`

        ID of the Workspace the API key belongs to, including when it is the organization's default Workspace.

  - `status: "active" or "archived" or "expired" or "inactive"`

    Status of the API key.

    - `"active"`

    - `"archived"`

    - `"expired"`

    - `"inactive"`
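
The `key_type`, `principal`, and `scope` fields constrain one another. The sketch below lists the combinations implied by the field descriptions above. The helper name `describe_key` and its output strings are hypothetical, and the pairings are one reading of those descriptions rather than an official validation rule.

```bash
# Hypothetical helper: summarizes a key from three response fields.
# Usage: describe_key <key_type> <principal.type or null> <scope.type>
describe_key() {
  case "$1:$2:$3" in
    # Principal-bound keys may belong to a Workspace or to the organization.
    user:user_actor:workspace | user:user_actor:organization)
      echo "acts as a User, scope: $3" ;;
    service_account:service_account_actor:workspace | \
    service_account:service_account_actor:organization)
      echo "acts as a Service Account, scope: $3" ;;
    # Legacy Workspace keys have a Workspace and no principal.
    legacy_workspace:null:workspace)
      echo "legacy Workspace key" ;;
    # Admin API keys have neither a Workspace nor a principal.
    legacy_admin:null:organization)
      echo "Admin API key" ;;
    # Assumption: any other combination is unexpected and is reported as an error.
    *)
      echo "unexpected combination: $1:$2:$3" >&2
      return 1 ;;
  esac
}

describe_key user user_actor workspace  # prints "acts as a User, scope: workspace"
```

With `jq` installed and the response saved to a hypothetical `key.json`, the arguments can come from `jq -r .key_type key.json`, `jq -r .principal.type key.json`, and `jq -r .scope.type key.json`. The second command prints `null` when `principal` is `null`.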

## Example

```bash
# API_KEY_ID is the ID of the key to retrieve; ANTHROPIC_API_KEY must hold an Admin API key.
curl "https://api.anthropic.com/v1/organizations/api_keys/$API_KEY_ID" \
    -H 'anthropic-version: 2026-10-21' \
    -H "Authorization: Bearer $ANTHROPIC_API_KEY"
```
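
By default, curl exits successfully even when the server returns an HTTP error, so a script should check the status code before parsing the body. The sketch below wraps the same request. The helper name `fetch_api_key` is hypothetical, and treating every status other than 200 as a failure is an assumption.

```bash
# Hypothetical helper: saves the response body to a file and checks the status.
# Usage: fetch_api_key <api_key_id> <output_file>
fetch_api_key() {
  local http_code
  # The body goes to the output file, so stdout holds only the status code.
  http_code=$(curl --silent --show-error \
    --output "$2" --write-out '%{http_code}' \
    "https://api.anthropic.com/v1/organizations/api_keys/$1" \
    -H 'anthropic-version: 2026-10-21' \
    -H "Authorization: Bearer ${ANTHROPIC_API_KEY:?set to an Admin API key}") || return 1
  # Assumption: only HTTP 200 counts as success.
  if [ "$http_code" != 200 ]; then
    echo "request failed with HTTP $http_code; response body saved to $2" >&2
    return 1
  fi
}
```

For example, `fetch_api_key "$API_KEY_ID" key.json && cat key.json` prints the body only on success and keeps any error response in `key.json` for inspection.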

### Response (200)

```json
{
  "id": "apikey_01BcDeFgHjKmNpQrStUvWxYz",
  "created_at": "2024-10-30T23:58:27.427722Z",
  "created_by": {
    "id": "user_01WxYzAbCdEfGhJkMnPqRsTu",
    "type": "user"
  },
  "expires_at": "2024-10-30T23:58:27.427722Z",
  "key_type": "user",
  "name": "Developer Key",
  "partial_key_hint": "sk-ant-api03-R2D...igAA",
  "principal": {
    "type": "user_actor",
    "user_id": "user_01WxYzAbCdEfGhJkMnPqRsTu"
  },
  "scope": {
    "type": "workspace",
    "workspace_id": "wrkspc_01AbCdEfGhJkLmNpQrStUvWx"
  },
  "status": "active",
  "type": "api_key"
}
```
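
The `expires_at` field is either an RFC 3339 timestamp or `null`, so an expiry check has to handle both cases. This is a minimal sketch, assuming timestamps are in UTC with a `Z` suffix like those in the sample response. The helpers `timestamp_digits` and `expires_before`, and the cutoff date, are hypothetical.

```bash
# Hypothetical helper: reduces a timestamp to YYYYMMDDhhmmss, dropping fractional seconds.
timestamp_digits() {
  printf '%s\n' "$1" | cut -c1-19 | tr -cd '0-9'
}

# Hypothetical helper: succeeds if the key expires strictly before the cutoff.
# Usage: expires_before <expires_at or null> <cutoff>
expires_before() {
  # A null expires_at means the key never expires.
  if [ "$1" = null ]; then
    return 1
  fi
  # Assumption: both values are UTC; other offsets are rejected, not converted.
  case "$1 $2" in
    *Z\ *Z) ;;
    *) echo "expected UTC timestamps ending in Z" >&2; return 2 ;;
  esac
  [ "$(timestamp_digits "$1")" -lt "$(timestamp_digits "$2")" ]
}

if expires_before 2024-10-30T23:58:27.427722Z 2024-11-01T00:00:00Z; then
  echo "expires before cutoff"  # printed for these two values
fi
```

The comparison has one-second precision. `jq -r .expires_at` prints either the timestamp or `null`, so its output can be passed directly as the first argument.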