---
title: Reveal Tunnel Token
url: https://platform.claude.com/docs/en/api/beta/tunnels/reveal_token
---

# Reveal Tunnel Token

**POST** `/v1/tunnels/{tunnel_id}/reveal_token`

The Tunnels API is in research preview. It requires the `anthropic-beta: mcp-tunnels-2026-06-22` header and may change without a deprecation period. It supersedes the Admin API endpoints at `/v1/organizations/tunnels`, which remain available during a migration window.

Reveals a tunnel's connector token. The value is fetched live on each call; Anthropic does not store it. Repeated calls return the same value until the token is rotated. The endpoint is exposed as POST so that the token does not appear in intermediary access logs.

## Path parameters

- `tunnel_id: string`

  ID of the tunnel (`tnl_...`).

## Headers

- `"anthropic-version": optional string`

  The version of the Claude API you want to use.

  Read more about [versioning and our version history](https://platform.claude.com/docs/en/api/versioning?sdk=http).

- `"anthropic-beta": optional array of AnthropicBeta`

  Although the header is typed as optional, this endpoint is in beta, so requests must include `mcp-tunnels-2026-06-22` in it.

  - `string`

  - `"computer-use-2024-10-22"`

  - `"computer-use-2025-01-24"`

  - `"output-128k-2025-02-19"`

  - `"mcp-client-2025-04-04"`

  - `"mcp-client-2025-11-20"`

  - `"dev-full-thinking-2025-05-14"`

  - `"interleaved-thinking-2025-05-14"`

  - `"code-execution-2025-05-22"`

  - `"context-1m-2025-08-07"`

  - `"context-management-2025-06-27"`

  - `"model-context-window-exceeded-2025-08-26"`

  - `"fast-mode-2026-02-01"`

  - `"output-300k-2026-03-24"`

  - `"user-profiles-2026-03-24"`

  - `"user-profiles-2026-08-18"`

  - `"user-profiles-2026-09-04"`

  - `"advisor-tool-2026-03-01"`

  - `"managed-agents-2026-04-01"`

  - `"dreaming-2026-04-21"`

  - `"thinking-token-count-2026-05-13"`

  - `"server-side-fallback-2026-06-01"`

  - `"server-side-fallback-2026-07-01"`

  - `"fallback-credit-2026-06-01"`

  - `"fallback-credit-2026-07-01"`

  - `"agent-memory-2026-07-22"`

  - `"mid-conversation-tool-changes-2026-07-01"`

  - `"compact-2026-01-12"`

  - `"computer-use-2025-11-24"`

  - `"mcp-tunnels-2026-06-22"`

  - `"structured-outputs-2025-11-13"`

  - `"task-budgets-2026-03-13"`

  - `"thinking-display-updates-2026-08-18"`

  - `"mid-conversation-output-config-2026-07-01"`

  - `"thinking-binding-controls-2026-08-01"`

  - `"mid-conversation-system-clear-at-2026-08-21"`

  - `"compact-2026-09-04"`

  - `"inline-tools-2026-09-15"`

  - `"mcp-client-2026-09-15"`

  - `"ce-plugins-2026-09-01"`

  - `"spend-limit-reads-2026-09-26"`

  - `"telemetry-destinations-2026-08-11"`

  - `"webhooks-2026-10-07"`

  - `"admin-user-sign-out-2026-10-08"`

  - `"message-threads-2026-08-12"`

  - `"analytics-usage-cost-2026-08-24"`

  - `"experimental-claude-tag-2026-10-21"`

  - `"admin-ip-allowlist-2026-10-22"`

  - `"ce-claude-code-managed-settings-2026-10-06"`

  - `"ce-connectors-2026-09-16"`

  - `"ce-project-tags-2026-10-09"`

  - `"efs-2026-10-01"`

  - `"google-managed-data-controls-2026-09-01"`

  - `"mcp-client-2026-11-21"`

  - `"platform-efs-attestation-2026-11-05"`

  - `"resumption-2026-10-08"`

  - `"thinking-display-titles-2026-12-01"`

  - `"user-profiles-billing-2026-10-01"`

- `"anthropic-workspace-id": optional string`

  Optional header to select the Workspace for this request. The value is a Workspace ID (for example, `wrkspc_011CZkZaBF1tNoB5wlCeusgy`).

  This header is only needed for credentials that can act on more than one Workspace. A credential that belongs to a specific Workspace may omit it; if the header is sent, it must match that Workspace.
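
The header rules above can be sketched as a small wrapper that always sends the required beta header and adds `anthropic-workspace-id` only when a Workspace ID is supplied. This is a minimal sketch: the function name `reveal_token` and its arguments are hypothetical, and it assumes `ANTHROPIC_API_KEY` is set, as in the Example section.

```bash
# Hypothetical helper: reveal_token TUNNEL_ID [WORKSPACE_ID]
# Assumption: ANTHROPIC_API_KEY is already set in the environment.
reveal_token() {
  local tunnel_id="$1"
  local workspace_id="${2:-}"

  # Reuse the positional parameters as a list of extra curl arguments.
  # The beta header is required for this endpoint.
  set -- -H 'anthropic-beta: mcp-tunnels-2026-06-22'

  # Send the Workspace header only when the caller passed an ID.
  if [ -n "$workspace_id" ]; then
    set -- "$@" -H "anthropic-workspace-id: $workspace_id"
  fi

  # -sS hides the progress meter but keeps errors; --fail exits non-zero on HTTP errors.
  curl "https://api.anthropic.com/v1/tunnels/$tunnel_id/reveal_token" \
      -X POST -sS --fail \
      -H 'Content-Length: 0' \
      -H 'anthropic-version: 2026-10-21' \
      -H "Authorization: Bearer $ANTHROPIC_API_KEY" \
      "$@"
}
```

Call `reveal_token "$TUNNEL_ID"` with a single-Workspace credential, or pass the Workspace ID as a second argument when the credential can act on more than one.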

## Returns

- `BetaTunnelToken object`

  A tunnel's connector token.

  - `type: "tunnel_token"`

  - `id: string`

    Stable identifier for the current token value. Changes when the token is rotated.

  - `tunnel_token: string`

    The connector token used to run the tunnel. Treat it as a credential.
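
Because `id` changes only when the token is rotated, a client can detect a rotation by comparing IDs instead of keeping a copy of the token. A minimal sketch follows. The function name `token_rotated` and the state file are hypothetical, and the `sed` extraction assumes the flat response object above with no escaped quotes in its values; a real JSON parser is more robust.

```bash
# Hypothetical helper: token_rotated STATE_FILE < response.json
# Exit status: 0 = rotated, 1 = unchanged or first run, 2 = no id found.
token_rotated() {
  local state_file="$1"
  local new_id old_id

  # Assumption: flat JSON object, no escaped quotes inside values.
  new_id=$(sed -n 's/.*"id"[[:space:]]*:[[:space:]]*"\([^"]*\)".*/\1/p')
  [ -n "$new_id" ] || return 2

  # A missing state file means there is no earlier id to compare against.
  old_id=$(cat "$state_file" 2>/dev/null || true)

  # Persist only the id, never the token itself.
  printf '%s\n' "$new_id" > "$state_file"

  [ -n "$old_id" ] && [ "$old_id" != "$new_id" ]
}
```

Pipe the response body into `token_rotated` inside an `if` statement, and update whatever uses the token when it exits with status 0.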

## Example

```bash
# Requires TUNNEL_ID (tnl_...) and ANTHROPIC_API_KEY; the request has no body.
curl "https://api.anthropic.com/v1/tunnels/$TUNNEL_ID/reveal_token" \
    -X POST \
    -H 'Content-Length: 0' \
    -H 'anthropic-version: 2026-10-21' \
    -H 'anthropic-beta: mcp-tunnels-2026-06-22' \
    -H "Authorization: Bearer $ANTHROPIC_API_KEY"
```

### Response (200)

```json
{
  "id": "id",
  "tunnel_token": "tunnel_token",
  "type": "tunnel_token"
}
```
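
Running the request directly prints the token to the terminal. One way to handle `tunnel_token` as a credential is to write it straight to a file that only its owner can read. This is a sketch under stated assumptions: the function name `save_tunnel_token` is hypothetical, and the `sed` extraction assumes the flat response shape shown above with no escaped quotes in the token.

```bash
# Hypothetical helper: save_tunnel_token DEST_FILE < response.json
save_tunnel_token() {
  local dest="$1"
  local token

  # Match the key followed by a colon, so the "type" value is not picked up.
  # Assumption: flat JSON object, no escaped quotes inside values.
  token=$(sed -n 's/.*"tunnel_token"[[:space:]]*:[[:space:]]*"\([^"]*\)".*/\1/p')
  if [ -z "$token" ]; then
    echo 'no tunnel_token in response' >&2
    return 1
  fi

  # umask applies only to new files, so remove any existing one first.
  rm -f "$dest"
  # The subshell keeps the restrictive umask (mode 600) out of the caller's shell.
  (umask 077 && printf '%s' "$token" > "$dest")
}
```

Append `| save_tunnel_token ./tunnel.token` (an example path) to the `curl` command so the token goes to the file instead of standard output.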