---
title: Reveal Tunnel Token
url: https://platform.claude.com/docs/en/api/beta/organization/mcp_tunnels/reveal_token
---

# Reveal Tunnel Token

**POST** `/v1/organizations/tunnels/{tunnel_id}/reveal_token`

**Deprecated.** This Admin API endpoint is superseded by `/v1/tunnels` on the Claude API and will be removed after a migration window. New integrations should use [`/v1/tunnels`](https://platform.claude.com/docs/en/api/beta/tunnels?sdk=http) with the `anthropic-beta: mcp-tunnels-2026-06-22` header and a WIF token carrying the `workspace:manage_tunnels` scope. Existing integrations continue to work with the `mcp-tunnels-2026-05-19` header and `org:manage_tunnels` scope during the migration window.

Return the tunnel's current connection token.

The value is fetched live on each call; Anthropic does not store it.
Repeated calls return the same value until the token is rotated.
The endpoint uses `POST` so that the token does not appear in
intermediary access logs.
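
During the migration window, each tunnels path pairs with its own beta header and token scope. The following is a minimal sketch of that pairing, using only the values in the deprecation notice. The helper name `tunnel_api_settings` is hypothetical, and the sketch assumes that every sub-path uses the same values as its prefix.

```bash
# Hypothetical helper: print "<beta header value> <token scope>" for a tunnels path.
# Assumption: sub-paths share the settings of their prefix.
tunnel_api_settings() {
  case "$1" in
    /v1/organizations/tunnels | /v1/organizations/tunnels/*)
      # Deprecated Admin API
      echo 'mcp-tunnels-2026-05-19 org:manage_tunnels' ;;
    /v1/tunnels | /v1/tunnels/*)
      # Replacement on the Claude API
      echo 'mcp-tunnels-2026-06-22 workspace:manage_tunnels' ;;
    *)
      echo "not a tunnels path: $1" >&2
      return 1 ;;
  esac
}

settings=$(tunnel_api_settings /v1/tunnels)
beta=${settings% *}   # text before the space
scope=${settings#* }  # text after the space
echo "anthropic-beta: $beta (scope: $scope)"
```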

## Path parameters

- `tunnel_id: string`

  ID of the Tunnel.

## Headers

- `"anthropic-version": optional string`

  The version of the Claude API you want to use.

  Read more about [versioning and our version history](https://platform.claude.com/docs/en/api/versioning?sdk=http).

- `"anthropic-beta": array of AnthropicBeta`

  This endpoint is in beta: requests must send `mcp-tunnels-2026-05-19` in this header.

  - `string`

  - `"computer-use-2024-10-22"`

  - `"computer-use-2025-01-24"`

  - `"output-128k-2025-02-19"`

  - `"mcp-client-2025-04-04"`

  - `"mcp-client-2025-11-20"`

  - `"dev-full-thinking-2025-05-14"`

  - `"interleaved-thinking-2025-05-14"`

  - `"code-execution-2025-05-22"`

  - `"context-1m-2025-08-07"`

  - `"context-management-2025-06-27"`

  - `"model-context-window-exceeded-2025-08-26"`

  - `"fast-mode-2026-02-01"`

  - `"output-300k-2026-03-24"`

  - `"user-profiles-2026-03-24"`

  - `"user-profiles-2026-08-18"`

  - `"user-profiles-2026-09-04"`

  - `"advisor-tool-2026-03-01"`

  - `"managed-agents-2026-04-01"`

  - `"dreaming-2026-04-21"`

  - `"thinking-token-count-2026-05-13"`

  - `"server-side-fallback-2026-06-01"`

  - `"server-side-fallback-2026-07-01"`

  - `"fallback-credit-2026-06-01"`

  - `"fallback-credit-2026-07-01"`

  - `"agent-memory-2026-07-22"`

  - `"mid-conversation-tool-changes-2026-07-01"`

  - `"compact-2026-01-12"`

  - `"computer-use-2025-11-24"`

  - `"mcp-tunnels-2026-06-22"`

  - `"structured-outputs-2025-11-13"`

  - `"task-budgets-2026-03-13"`

  - `"thinking-display-updates-2026-08-18"`

  - `"mid-conversation-output-config-2026-07-01"`

  - `"thinking-binding-controls-2026-08-01"`

  - `"mid-conversation-system-clear-at-2026-08-21"`

  - `"compact-2026-09-04"`

  - `"inline-tools-2026-09-15"`

  - `"mcp-client-2026-09-15"`

  - `"ce-plugins-2026-09-01"`

  - `"spend-limit-reads-2026-09-26"`

  - `"telemetry-destinations-2026-08-11"`

  - `"webhooks-2026-10-07"`

  - `"admin-user-sign-out-2026-10-08"`

  - `"message-threads-2026-08-12"`

  - `"analytics-usage-cost-2026-08-24"`

  - `"experimental-claude-tag-2026-10-21"`

  - `"admin-ip-allowlist-2026-10-22"`

  - `"ce-claude-code-managed-settings-2026-10-06"`

  - `"ce-connectors-2026-09-16"`

  - `"ce-project-tags-2026-10-09"`

  - `"efs-2026-10-01"`

  - `"google-managed-data-controls-2026-09-01"`

  - `"mcp-client-2026-11-21"`

  - `"platform-efs-attestation-2026-11-05"`

  - `"resumption-2026-10-08"`

  - `"thinking-display-titles-2026-12-01"`

  - `"user-profiles-billing-2026-10-01"`

## Returns

- `BetaOrganizationTunnelToken object`

  - `type: "tunnel_token"`

    Object type. Always `tunnel_token` for Tunnel Tokens.

    default: `tunnel_token`

  - `id: string`

    Stable identifier for the current token value. Changes when the token is
    rotated.

  - `tunnel_token: string`

    The tunnel's connection token.
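
Because `id` changes only when the token is rotated, a client can detect rotation by comparing IDs instead of keeping a copy of the secret. The following is a minimal sketch, assuming the flat response shape above. The helper names and the `ttkn_old` and `ttkn_new` IDs are hypothetical, and `sed` stands in for a real JSON parser.

```bash
# Hypothetical helper: read a response on stdin and print its "id" field.
# Assumption: the JSON is flat, so a sed pattern is sufficient.
token_id() {
  sed -n 's/.*"id"[[:space:]]*:[[:space:]]*"\([^"]*\)".*/\1/p'
}

# Hypothetical helper: compare a saved ID ($1) with a response body ($2).
rotation_status() {
  local current
  current=$(printf '%s\n' "$2" | token_id)
  if [ -z "$current" ]; then
    # Fail instead of reporting a rotation when the body has no ID.
    echo 'no id in response' >&2
    return 1
  fi
  if [ "$current" = "$1" ]; then echo unchanged; else echo rotated; fi
}

# Placeholder response, not real API output.
response='{"id": "ttkn_new", "tunnel_token": "placeholder", "type": "tunnel_token"}'
rotation_status ttkn_old "$response"
# rotated
```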

## Errors

Any method can also return the general [HTTP errors](https://platform.claude.com/docs/en/api/errors?sdk=http).

Each code below is the value of `error.details.error_code` in the response body.

- `sandbox_egress_restricted` (HTTP status 403)

  The request came from a Claude sandbox with restricted network access, and such sandboxes cannot call this endpoint. Send the request from outside the sandbox, or from a sandbox with unrestricted network access.
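
A client can tell this case apart from other failures by checking both the HTTP status and the error code. The following is a minimal sketch, assuming `error_code` appears only once in the body. The helper name `explain_failure` is hypothetical, the sample body is trimmed to the `error.details.error_code` path, and `sed` stands in for a real JSON parser.

```bash
# Hypothetical helper: print a hint for an HTTP status ($1) and response body ($2).
# Assumption: "error_code" occurs at most once in the body.
explain_failure() {
  local code
  code=$(printf '%s\n' "$2" |
    sed -n 's/.*"error_code"[[:space:]]*:[[:space:]]*"\([^"]*\)".*/\1/p')
  case "$1:$code" in
    403:sandbox_egress_restricted)
      echo 'send from outside the restricted sandbox' ;;
    *)
      echo "general HTTP error $1" ;;
  esac
}

# Trimmed placeholder body, not real API output.
body='{"error": {"details": {"error_code": "sandbox_egress_restricted"}}}'
explain_failure 403 "$body"
# send from outside the restricted sandbox
```

With `curl`, the status can be captured with `-w '%{http_code}'` while `-o` writes the body to a file.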

## Example

```bash
# Set TUNNEL_ID and ANTHROPIC_API_KEY first. The POST has no body, hence Content-Length: 0.
curl "https://api.anthropic.com/v1/organizations/tunnels/$TUNNEL_ID/reveal_token" \
    -X POST \
    -H 'Content-Length: 0' \
    -H 'anthropic-version: 2026-10-21' \
    -H 'anthropic-beta: mcp-tunnels-2026-05-19' \
    -H "Authorization: Bearer $ANTHROPIC_API_KEY"
```

### Response (200)

```json
{
  "id": "ttkn_bb97000eaec162831399ca9b6684a4fdf5be49ace5683057b017aab5c87e19e0",
  "tunnel_token": "eyJhIjoiRVhBTVBMRSIsInQiOiJFWEFNUExFIiwicyI6IkVYQU1QTEUifQ==",
  "type": "tunnel_token"
}
```
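
The response body contains the token itself, so printing it can leave the secret in terminal or CI logs. The following is a minimal sketch that writes only `tunnel_token` to a file readable by its owner alone, assuming the flat response shape above. The helper name `save_tunnel_token` and the file name are hypothetical, and `sed` stands in for a real JSON parser.

```bash
# Hypothetical helper: read a response on stdin and save tunnel_token to the file $1.
# The body runs in a subshell, so the umask change does not affect the caller.
save_tunnel_token() (
  # The colon after the key prevents a match on "type": "tunnel_token".
  token=$(sed -n 's/.*"tunnel_token"[[:space:]]*:[[:space:]]*"\([^"]*\)".*/\1/p')
  if [ -z "$token" ]; then
    echo 'no tunnel_token in response' >&2
    exit 1  # leaves only the subshell
  fi
  umask 077        # new files are created with mode 0600
  rm -f -- "$1"    # umask applies only to newly created files
  printf '%s' "$token" > "$1"
)

# Offline demonstration with a placeholder response.
dir=$(mktemp -d)
printf '%s\n' '{"id": "ttkn_example", "tunnel_token": "placeholder", "type": "tunnel_token"}' |
  save_tunnel_token "$dir/tunnel.token"
```

To use it with a live request, pipe the `curl` command into `save_tunnel_token` with a destination path.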