---
title: Revoke API Key
url: https://platform.claude.com/docs/en/api/beta/organization/api_keys/revoke
---

# Revoke API Key

**POST** `/v1/organizations/api_keys/{api_key_id}/revoke`

Permanently revoke an API key. This can't be undone.

The key's `status` becomes `archived`, and requests that use it are refused. If the
revoke request returns a 5xx error, the API key might still work, so send the request again.
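
A minimal sketch of that retry behavior, assuming `curl` is installed and `ANTHROPIC_API_KEY` is set. The function name `revoke_api_key`, the `MAX_ATTEMPTS` and `RETRY_DELAY` settings, the exponential backoff, and the choice to also retry when no HTTP response arrives are illustrative assumptions, not part of the API.

```bash
# Hypothetical helper: revoke a key, retrying while the outcome is uncertain.
revoke_api_key() {
  local api_key_id="$1"
  local max_attempts="${MAX_ATTEMPTS:-5}" # assumed limit
  local delay="${RETRY_DELAY:-1}"         # assumed first delay, in seconds
  local attempt=1
  local http_code

  while [ "$attempt" -le "$max_attempts" ]; do
    # Keep only the HTTP status code; use 000 when curl itself fails.
    http_code=$(curl -sS -o /dev/null -w '%{http_code}' -X POST \
      "https://api.anthropic.com/v1/organizations/api_keys/${api_key_id}/revoke" \
      -H 'Content-Length: 0' \
      -H 'anthropic-version: 2026-10-21' \
      -H "Authorization: Bearer ${ANTHROPIC_API_KEY}") || http_code="000"

    case "$http_code" in
      200)
        echo "revoked ${api_key_id}"
        return 0
        ;;
      5?? | 000)
        # The key might still work. Retrying on 000 is an assumption.
        echo "attempt ${attempt} returned ${http_code}" >&2
        ;;
      *)
        # Any other status: stop and let the caller inspect the error.
        echo "revoke failed with HTTP ${http_code}" >&2
        return 1
        ;;
    esac

    # Wait before the next attempt, doubling the delay each time.
    if [ "$attempt" -lt "$max_attempts" ]; then
      sleep "$delay"
      delay=$((delay * 2))
    fi
    attempt=$((attempt + 1))
  done

  echo "giving up: ${api_key_id} might still work" >&2
  return 1
}
```

Call it as `revoke_api_key "$API_KEY_ID"`. A nonzero exit status means the revocation was not confirmed, so treat the key as possibly still usable.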

## Path parameters

- `api_key_id: string`

  ID of the API key.

## Headers

- `"anthropic-version": optional string`

  The version of the Claude API you want to use.

  Read more about [versioning and our version history](https://platform.claude.com/docs/en/api/versioning?sdk=http).

## Returns

- `BetaAPIKey object`

  - `type: "api_key"`

    Object type.

    For API keys, this is always `"api_key"`.

    default: api_key

  - `id: string`

    ID of the API key.

  - `created_at: string`

    RFC 3339 datetime string indicating when the API key was created.

    format: date-time

  - `created_by: BetaAPIKeyCreatedBy or null`

    The ID and type of the actor that created the API key, or `null` when the
    creator is not recorded (legacy, workload-identity-federated, or
    system-created keys).

    - `type: "service_account" or "user"`

      Type of the actor that created the object.

      - `"service_account"`

      - `"user"`

    - `id: string`

      ID of the actor that created the object.

  - `expires_at: string or null`

    RFC 3339 datetime string indicating when the API key expires, or `null` if it never expires.

    format: date-time

  - `key_type: BetaAPIKeyType`

    Type of the API key.

    - `"user"` or `"service_account"`: acts as the user or service account in `principal`.
    - `"legacy_workspace"`: has a Workspace and no `principal`.
    - `"legacy_admin"`: an Admin API key, which has no Workspace and no `principal`.

    No type will ever carry additional data of its own, because `principal` and `scope` already hold that information.

    - `"legacy_admin"`

    - `"legacy_workspace"`

    - `"service_account"`

    - `"user"`

  - `name: string`

    Name of the API key.

  - `partial_key_hint: string or null`

    Partially redacted hint for the API key.

  - `principal: BetaAPIKeyUserActor or BetaAPIKeyServiceAccountActor or null`

    The principal the API key acts as (a User or a Service Account), or `null` if the API key is not bound to a principal.

    - `BetaAPIKeyUserActor object`

      - `type: "user_actor"`

        Principal type. Always `"user_actor"` for a User.

        default: user_actor

      - `user_id: string`

        ID of the User the API key acts as.

    - `BetaAPIKeyServiceAccountActor object`

      - `type: "service_account_actor"`

        Principal type. Always `"service_account_actor"` for a Service Account.

        default: service_account_actor

      - `service_account_id: string`

        ID of the Service Account the API key acts as.

  - `scope: BetaAPIKeyOrganizationScope or BetaAPIKeyWorkspaceScope`

    Where the API key belongs. A key that belongs to a Workspace has the scope `{"type": "workspace", "workspace_id": "wrkspc_..."}`, with the Workspace's real ID even when it is the organization's default Workspace. An Admin API key, or a principal-bound API key that has no Workspace, has the scope `{"type": "organization"}`.

    - `BetaAPIKeyOrganizationScope object`

      - `type: "organization"`

        Scope type. Always `"organization"`: the API key has no Workspace. Only a principal-bound API key or an Admin API key can have this scope.

        default: organization

    - `BetaAPIKeyWorkspaceScope object`

      - `type: "workspace"`

        Scope type. Always `"workspace"`: the API key belongs to one Workspace.

        default: workspace

      - `workspace_id: string`

        ID of the Workspace the API key belongs to, including when it is the organization's default Workspace.

  - `status: "active" or "archived" or "expired" or "inactive"`

    Status of the API key.

    - `"active"`

    - `"archived"`

    - `"expired"`

    - `"inactive"`
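
The descriptions of `key_type`, `principal`, and `scope` imply a small set of combinations. A minimal sketch that maps them to a readable summary, assuming the pairings inferred from those descriptions (for example, `"user"` with `"user_actor"`). The function name `describe_api_key` and its output strings are hypothetical.

```bash
# Hypothetical helper. Arguments: key_type, principal type ("null" when
# principal is null), and scope type.
describe_api_key() {
  # Assumption: these pairings are inferred from the field descriptions.
  case "$1:$2:$3" in
    user:user_actor:workspace | user:user_actor:organization)
      echo "acts as a User, scope: $3"
      ;;
    service_account:service_account_actor:workspace | \
    service_account:service_account_actor:organization)
      echo "acts as a Service Account, scope: $3"
      ;;
    legacy_workspace:null:workspace)
      echo "Workspace key with no principal"
      ;;
    legacy_admin:null:organization)
      echo "Admin API key with no Workspace and no principal"
      ;;
    *)
      echo "unexpected combination: $1, $2, $3" >&2
      return 1
      ;;
  esac
}

describe_api_key user user_actor workspace # prints "acts as a User, scope: workspace"
```

If `jq` is available, `jq -r '.key_type, (.principal.type // "null"), .scope.type'` extracts the three values from a response body, one per line.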

## Errors

Like any method, this one can also return the general [HTTP errors](https://platform.claude.com/docs/en/api/errors?sdk=http).

Each code below is the value of `error.details.error_code` in the response body.

- `api_key_requester_unconfirmed` (HTTP status 403)

  The API could not confirm that this request came from your organization, so it refused a change to an API key.

  - If you were updating an API key, the key did not change.
  - If you were archiving a service account, it is archived, but some of its API keys are not.
  - If you were removing a user, they are still a member, but they may be signed out and some of their API keys may be turned off.

  It is safe to send the same request again. If the error continues, contact Anthropic support and give them the `request_id` from this response.

- `sandbox_egress_restricted` (HTTP status 403)

  The request came from a Claude sandbox with restricted network access, which is not allowed to make this request. Send it from outside the sandbox, or from a sandbox with unrestricted network access.
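
Both codes share HTTP status 403, so a script has to read `error.details.error_code` to tell them apart. A minimal sketch, assuming each field name appears once in the body so that a simple `sed` match is enough. The helper names, the action strings, and the trimmed sample body are hypothetical.

```bash
# Hypothetical helper: print the string value of field $1 from JSON text $2.
# Assumption: the field name appears once; this is not a full JSON parser.
json_string_field() {
  printf '%s\n' "$2" | tr '\n' ' ' |
    sed -n "s/.*\"$1\"[[:space:]]*:[[:space:]]*\"\([^\"]*\)\".*/\1/p"
}

# Hypothetical helper: suggest a next step for an error response body.
next_step_for_error() {
  case "$(json_string_field error_code "$1")" in
    api_key_requester_unconfirmed)
      # Safe to resend; keep request_id in case support needs it.
      echo "retry (request_id: $(json_string_field request_id "$1"))"
      ;;
    sandbox_egress_restricted)
      # Resending from the same restricted sandbox will not help.
      echo "resend from outside the restricted sandbox"
      ;;
    *)
      echo "check the general HTTP errors"
      ;;
  esac
}

# Hypothetical body, trimmed to the field the helper reads.
body='{"error": {"details": {"error_code": "sandbox_egress_restricted"}}}'
next_step_for_error "$body" # prints "resend from outside the restricted sandbox"
```

In production code, a real JSON parser is safer; with `jq`, the code is `jq -r '.error.details.error_code'`.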

## Example

```bash
curl "https://api.anthropic.com/v1/organizations/api_keys/$API_KEY_ID/revoke" \
    -X POST \
    -H 'Content-Length: 0' \
    -H 'anthropic-version: 2026-10-21' \
    -H "Authorization: Bearer $ANTHROPIC_API_KEY"
```

### Response (200)

```json
{
  "id": "apikey_01BcDeFgHjKmNpQrStUvWxYz",
  "created_at": "2024-10-30T23:58:27.427722Z",
  "created_by": {
    "id": "user_01WxYzAbCdEfGhJkMnPqRsTu",
    "type": "user"
  },
  "expires_at": "2024-10-30T23:58:27.427722Z",
  "key_type": "user",
  "name": "Developer Key",
  "partial_key_hint": "sk-ant-api03-R2D...igAA",
  "principal": {
    "type": "user_actor",
    "user_id": "user_01WxYzAbCdEfGhJkMnPqRsTu"
  },
  "scope": {
    "type": "workspace",
    "workspace_id": "wrkspc_01AbCdEfGhJkLmNpQrStUvWx"
  },
  "status": "active",
  "type": "api_key"
}
```
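
Because a successful revoke sets `status` to `archived`, a script can check that field before treating the key as revoked. A minimal sketch, assuming the response body arrives on standard input with `"status"` and its value on the same line. The function name `is_revoked` and the trimmed sample body are hypothetical.

```bash
# Hypothetical helper: succeed only if the JSON on stdin reports "archived".
# Assumption: "status" and its value are on the same line.
is_revoked() {
  grep -Eq '"status"[[:space:]]*:[[:space:]]*"archived"'
}

# Hypothetical body, trimmed to two fields.
response='{"status": "archived", "type": "api_key"}'

if printf '%s\n' "$response" | is_revoked; then
  echo "key is revoked" # this branch runs for the sample body
else
  echo "key is not confirmed revoked" >&2
fi
```

To check a live call, pipe the output of the `curl` command into `is_revoked`.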