---
title: Rotate Tunnel Token
url: https://platform.claude.com/docs/en/api/beta/tunnels/rotate_token
---

# Rotate Tunnel Token

**POST** `/v1/tunnels/{tunnel_id}/rotate_token`

The Tunnels API is in research preview. It requires the `anthropic-beta: mcp-tunnels-2026-06-22` header and may change without a deprecation period. It supersedes the Admin API endpoints at `/v1/organizations/tunnels`, which remain available during a migration window.

Rotates a tunnel's connector token. Rotation invalidates the current token for new connections and returns a fresh value; established connections are not severed. A connector restarted after rotation must use the new value.
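
Because a restarted connector must use the new value, one reasonable order of operations is to rotate, save the response, and only then restart. The minimal sketch here reuses the URL and headers from this page's example; the function names `rotate_then_restart` and `restart_connector` and the output file are hypothetical.

```bash
# Hypothetical placeholder: replace with however you restart your connector.
restart_connector() {
  echo "restart connector using $1"
}

# Hypothetical helper: rotate the token, save the response, then restart.
rotate_then_restart() {
  tunnel_id=$1
  out_file=$2

  # mktemp creates the file readable and writable by the owner only.
  tmp_file=$(mktemp "$out_file.XXXXXX") || return 1

  # --fail makes curl exit non-zero on HTTP errors, so no restart happens.
  if ! curl --fail --silent --show-error \
      "https://api.anthropic.com/v1/tunnels/$tunnel_id/rotate_token" \
      -H 'Content-Type: application/json' \
      -H 'anthropic-version: 2026-10-21' \
      -H 'anthropic-beta: mcp-tunnels-2026-06-22' \
      -H "Authorization: Bearer $ANTHROPIC_API_KEY" \
      -d '{}' > "$tmp_file"; then
    rm -f "$tmp_file"
    return 1
  fi

  # Replace the saved response only after a successful call.
  mv "$tmp_file" "$out_file" || return 1
  restart_connector "$out_file"
}
```

Writing to a temporary file first keeps a failed request from overwriting the saved response. A request that fails in transit may still have rotated the token on the server, so you may need to rotate again before restarting.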

## Path parameters

- `tunnel_id: string`

  ID of the tunnel (`tnl_...`).
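
A client can check the documented `tnl_` prefix before building the request URL, which catches an empty or mistyped ID early. In this sketch, `rotate_url` is a hypothetical helper, and it assumes nothing about the ID format beyond that prefix.

```bash
# Hypothetical helper: print the endpoint URL for a tunnel ID.
rotate_url() {
  case $1 in
    # Accept "tnl_" followed by at least one character (assumed minimum check).
    tnl_?*)
      printf 'https://api.anthropic.com/v1/tunnels/%s/rotate_token\n' "$1"
      ;;
    *)
      echo "expected a tunnel ID starting with tnl_" >&2
      return 1
      ;;
  esac
}
```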

## Headers

- `"anthropic-version": optional string`

  The version of the Claude API you want to use.

  Read more about [versioning and our version history](https://platform.claude.com/docs/en/api/versioning?sdk=http).

- `"anthropic-beta": optional array of AnthropicBeta`

  This endpoint is in beta: requests must send `mcp-tunnels-2026-06-22` in this header.

  - `string`

  - `"computer-use-2024-10-22"`

  - `"computer-use-2025-01-24"`

  - `"output-128k-2025-02-19"`

  - `"mcp-client-2025-04-04"`

  - `"mcp-client-2025-11-20"`

  - `"dev-full-thinking-2025-05-14"`

  - `"interleaved-thinking-2025-05-14"`

  - `"code-execution-2025-05-22"`

  - `"context-1m-2025-08-07"`

  - `"context-management-2025-06-27"`

  - `"model-context-window-exceeded-2025-08-26"`

  - `"fast-mode-2026-02-01"`

  - `"output-300k-2026-03-24"`

  - `"user-profiles-2026-03-24"`

  - `"user-profiles-2026-08-18"`

  - `"user-profiles-2026-09-04"`

  - `"advisor-tool-2026-03-01"`

  - `"managed-agents-2026-04-01"`

  - `"dreaming-2026-04-21"`

  - `"thinking-token-count-2026-05-13"`

  - `"server-side-fallback-2026-06-01"`

  - `"server-side-fallback-2026-07-01"`

  - `"fallback-credit-2026-06-01"`

  - `"fallback-credit-2026-07-01"`

  - `"agent-memory-2026-07-22"`

  - `"mid-conversation-tool-changes-2026-07-01"`

  - `"compact-2026-01-12"`

  - `"computer-use-2025-11-24"`

  - `"mcp-tunnels-2026-06-22"`

  - `"structured-outputs-2025-11-13"`

  - `"task-budgets-2026-03-13"`

  - `"thinking-display-updates-2026-08-18"`

  - `"mid-conversation-output-config-2026-07-01"`

  - `"thinking-binding-controls-2026-08-01"`

  - `"mid-conversation-system-clear-at-2026-08-21"`

  - `"compact-2026-09-04"`

  - `"inline-tools-2026-09-15"`

  - `"mcp-client-2026-09-15"`

  - `"ce-plugins-2026-09-01"`

  - `"spend-limit-reads-2026-09-26"`

  - `"telemetry-destinations-2026-08-11"`

  - `"webhooks-2026-10-07"`

  - `"admin-user-sign-out-2026-10-08"`

  - `"message-threads-2026-08-12"`

  - `"analytics-usage-cost-2026-08-24"`

  - `"experimental-claude-tag-2026-10-21"`

  - `"admin-ip-allowlist-2026-10-22"`

  - `"ce-claude-code-managed-settings-2026-10-06"`

  - `"ce-connectors-2026-09-16"`

  - `"ce-project-tags-2026-10-09"`

  - `"efs-2026-10-01"`

  - `"google-managed-data-controls-2026-09-01"`

  - `"mcp-client-2026-11-21"`

  - `"platform-efs-attestation-2026-11-05"`

  - `"resumption-2026-10-08"`

  - `"thinking-display-titles-2026-12-01"`

  - `"user-profiles-billing-2026-10-01"`

- `"anthropic-workspace-id": optional string`

  Selects the Workspace for this request. The value is a Workspace ID (for example, `wrkspc_011CZkZaBF1tNoB5wlCeusgy`).

  Only needed for credentials that can act on more than one Workspace. A credential that belongs to a specific Workspace may omit it; if sent, it must match that Workspace.
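
The header rules above can be sketched as a small wrapper that always sends the beta header and adds `anthropic-workspace-id` only when a Workspace ID is given. The function name `rotate_in_workspace` is hypothetical; the header values are the ones used in this page's example.

```bash
# Hypothetical helper: rotate_in_workspace TUNNEL_ID [WORKSPACE_ID]
rotate_in_workspace() {
  tunnel_id=$1
  workspace_id=${2:-}

  # Reuse the positional parameters as the list of curl header arguments.
  set -- \
    -H 'Content-Type: application/json' \
    -H 'anthropic-version: 2026-10-21' \
    -H 'anthropic-beta: mcp-tunnels-2026-06-22' \
    -H "Authorization: Bearer $ANTHROPIC_API_KEY"

  # Only needed for credentials that can act on more than one Workspace.
  if [ -n "$workspace_id" ]; then
    set -- "$@" -H "anthropic-workspace-id: $workspace_id"
  fi

  curl --fail --silent --show-error "$@" -d '{}' \
    "https://api.anthropic.com/v1/tunnels/$tunnel_id/rotate_token"
}
```

For example, `rotate_in_workspace "$TUNNEL_ID" wrkspc_011CZkZaBF1tNoB5wlCeusgy` targets that Workspace, while omitting the second argument leaves the header out.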

## Body parameters

- `reason: optional string or null`

  Optional free-text reason for the rotation, recorded for auditing.

  maxLength: 1024
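
Because `reason` is free text, it has to be escaped before it goes into the JSON body. This minimal sketch enforces the 1024 limit locally and escapes backslashes and double quotes. The `build_body` name is hypothetical, and the sketch assumes the shell's `${#reason}` count is a close enough stand-in for how the server measures length.

```bash
# Hypothetical helper: print the JSON request body for an optional reason.
build_body() {
  reason=${1:-}

  # reason is optional, so an empty value yields an empty object.
  if [ -z "$reason" ]; then
    printf '{}\n'
    return 0
  fi

  # Assumption: the shell's length count approximates the server's maxLength.
  if [ "${#reason}" -gt 1024 ]; then
    echo "reason exceeds 1024 characters" >&2
    return 1
  fi

  # Reject control characters (such as newlines) rather than escaping them.
  case $reason in
    *[[:cntrl:]]*)
      echo "reason contains control characters" >&2
      return 1
      ;;
  esac

  # Escape backslashes first, then double quotes.
  escaped=$(printf '%s\n' "$reason" | sed -e 's/\\/\\\\/g' -e 's/"/\\"/g')
  printf '{"reason": "%s"}\n' "$escaped"
}
```

The output can replace the `'{}'` body in a request, for example `-d "$(build_body 'scheduled rotation')"`.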

## Returns

- `BetaTunnelToken object`

  A tunnel's connector token.

  - `type: "tunnel_token"`

  - `id: string`

    Identifier for the current token value. It stays the same until the token is rotated, then changes.

  - `tunnel_token: string`

    The connector token used to run the tunnel. Treat it as a credential.
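
Since `id` changes on rotation, comparing it with the previous value is one way to confirm a new token was issued without printing the token itself. In this sketch, `json_field` and `store_rotated_token` are hypothetical helpers, and the `sed` parsing assumes a flat response whose string values contain no escaped quotes; a JSON parser such as `jq` would be more robust.

```bash
# Hypothetical helper: json_field NAME JSON
# Assumption: flat JSON object with string values and no escaped quotes.
json_field() {
  printf '%s' "$2" | tr '\n' ' ' |
    sed -n "s/.*\"$1\"[[:space:]]*:[[:space:]]*\"\([^\"]*\)\".*/\1/p"
}

# Hypothetical helper: store_rotated_token RESPONSE PREVIOUS_ID TOKEN_FILE
store_rotated_token() {
  response=$1
  previous_id=$2
  token_file=$3

  new_id=$(json_field id "$response")
  token=$(json_field tunnel_token "$response")

  # Refuse to write anything if a field is missing or the id did not change.
  if [ -z "$new_id" ] || [ -z "$token" ] || [ "$new_id" = "$previous_id" ]; then
    echo "response does not contain a new token" >&2
    return 1
  fi

  # Recreate the file under umask 077 so only the owner can read it.
  (umask 077 && rm -f "$token_file" && printf '%s\n' "$token" > "$token_file") || return 1

  # Print the identifier, not the credential.
  printf '%s\n' "$new_id"
}
```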

## Example

```bash
# Set TUNNEL_ID and ANTHROPIC_API_KEY first; -d makes curl send a POST request.
curl "https://api.anthropic.com/v1/tunnels/$TUNNEL_ID/rotate_token" \
    -H 'Content-Type: application/json' \
    -H 'anthropic-version: 2026-10-21' \
    -H 'anthropic-beta: mcp-tunnels-2026-06-22' \
    -H "Authorization: Bearer $ANTHROPIC_API_KEY" \
    -d '{}'
```

### Response (200)

```json
{
  "id": "id",
  "tunnel_token": "tunnel_token",
  "type": "tunnel_token"
}
```