---
title: Rotate Tunnel Token
url: https://platform.claude.com/docs/en/api/beta/organization/mcp_tunnels/rotate_token
---

# Rotate Tunnel Token

**POST** `/v1/organizations/tunnels/{tunnel_id}/rotate_token`

**Deprecated.** This Admin API endpoint is superseded by `/v1/tunnels` on the Claude API and will be removed after a migration window. New integrations should use [`/v1/tunnels`](https://platform.claude.com/docs/en/api/beta/tunnels?sdk=http) with the `anthropic-beta: mcp-tunnels-2026-06-22` header and a WIF token carrying the `workspace:manage_tunnels` scope. Existing integrations continue to work with the `mcp-tunnels-2026-05-19` header and `org:manage_tunnels` scope during the migration window.
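
The path, beta header, and scope change together during migration, so it can help to keep them in one place. This is a minimal sketch; the `tunnel_api_config` function, its `current` and `legacy` labels, and the variable names are hypothetical. It covers only the base paths, since the routes under `/v1/tunnels` are documented separately.

```bash
# Hypothetical helper: select the settings for one of the two tunnel APIs.
# Usage: tunnel_api_config current|legacy
tunnel_api_config() {
  case $1 in
    current)
      # Claude API, for new integrations (WIF token).
      TUNNELS_PATH='/v1/tunnels'
      TUNNELS_BETA='mcp-tunnels-2026-06-22'
      TUNNELS_SCOPE='workspace:manage_tunnels'
      ;;
    legacy)
      # Deprecated Admin API, usable only during the migration window.
      TUNNELS_PATH='/v1/organizations/tunnels'
      TUNNELS_BETA='mcp-tunnels-2026-05-19'
      TUNNELS_SCOPE='org:manage_tunnels'
      ;;
    *)
      echo "unknown tunnel API: $1" >&2
      return 1
      ;;
  esac
}
```

After `tunnel_api_config legacy`, a request can send `-H "anthropic-beta: $TUNNELS_BETA"`. `TUNNELS_SCOPE` is informational: it names the scope the credential must carry and is not sent as a header.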

Invalidate the tunnel's current token for new connections and return a fresh value.

Rotation does not sever established connections, but a connector
restarted after rotation must use the new token. You can supply an
optional `reason`, which is captured for operational context.

## Path parameters

- `tunnel_id: string`

  ID of the Tunnel.

## Headers

- `"anthropic-version": optional string`

  The version of the Claude API you want to use.

  Read more about [versioning and our version history](https://platform.claude.com/docs/en/api/versioning?sdk=http).

- `"anthropic-beta": array of AnthropicBeta`

  This endpoint is in beta: requests must send `mcp-tunnels-2026-05-19` in this header. That value is not among the named literals below; pass it as a plain `string`.

  - `string`

  - `"computer-use-2024-10-22"`

  - `"computer-use-2025-01-24"`

  - `"output-128k-2025-02-19"`

  - `"mcp-client-2025-04-04"`

  - `"mcp-client-2025-11-20"`

  - `"dev-full-thinking-2025-05-14"`

  - `"interleaved-thinking-2025-05-14"`

  - `"code-execution-2025-05-22"`

  - `"context-1m-2025-08-07"`

  - `"context-management-2025-06-27"`

  - `"model-context-window-exceeded-2025-08-26"`

  - `"fast-mode-2026-02-01"`

  - `"output-300k-2026-03-24"`

  - `"user-profiles-2026-03-24"`

  - `"user-profiles-2026-08-18"`

  - `"user-profiles-2026-09-04"`

  - `"advisor-tool-2026-03-01"`

  - `"managed-agents-2026-04-01"`

  - `"dreaming-2026-04-21"`

  - `"thinking-token-count-2026-05-13"`

  - `"server-side-fallback-2026-06-01"`

  - `"server-side-fallback-2026-07-01"`

  - `"fallback-credit-2026-06-01"`

  - `"fallback-credit-2026-07-01"`

  - `"agent-memory-2026-07-22"`

  - `"mid-conversation-tool-changes-2026-07-01"`

  - `"compact-2026-01-12"`

  - `"computer-use-2025-11-24"`

  - `"mcp-tunnels-2026-06-22"`

  - `"structured-outputs-2025-11-13"`

  - `"task-budgets-2026-03-13"`

  - `"thinking-display-updates-2026-08-18"`

  - `"mid-conversation-output-config-2026-07-01"`

  - `"thinking-binding-controls-2026-08-01"`

  - `"mid-conversation-system-clear-at-2026-08-21"`

  - `"compact-2026-09-04"`

  - `"inline-tools-2026-09-15"`

  - `"mcp-client-2026-09-15"`

  - `"ce-plugins-2026-09-01"`

  - `"spend-limit-reads-2026-09-26"`

  - `"telemetry-destinations-2026-08-11"`

  - `"webhooks-2026-10-07"`

  - `"admin-user-sign-out-2026-10-08"`

  - `"message-threads-2026-08-12"`

  - `"analytics-usage-cost-2026-08-24"`

  - `"experimental-claude-tag-2026-10-21"`

  - `"admin-ip-allowlist-2026-10-22"`

  - `"ce-claude-code-managed-settings-2026-10-06"`

  - `"ce-connectors-2026-09-16"`

  - `"ce-project-tags-2026-10-09"`

  - `"efs-2026-10-01"`

  - `"google-managed-data-controls-2026-09-01"`

  - `"mcp-client-2026-11-21"`

  - `"platform-efs-attestation-2026-11-05"`

  - `"resumption-2026-10-08"`

  - `"thinking-display-titles-2026-12-01"`

  - `"user-profiles-billing-2026-10-01"`

## Body parameters

- `reason: optional string or null`

  Optional free-text reason for the rotation, recorded for audit.

  maxLength: 1024
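
A request that includes `reason` might look like the following minimal sketch. It assumes the body is JSON sent with `content-type: application/json`, and that `TUNNEL_ID` and `ANTHROPIC_API_KEY` are set. The helper names `rotate_body` and `rotate_with_reason` are hypothetical.

```bash
# Hypothetical helper: print a JSON body for a single-line reason.
rotate_body() {
  reason=$1

  # Enforce maxLength locally. Depending on shell and locale,
  # ${#reason} counts either characters or bytes.
  if [ "${#reason}" -gt 1024 ]; then
    echo 'reason is longer than 1024' >&2
    return 1
  fi

  # Control characters need JSON escapes this sketch does not produce.
  case $reason in
    *[[:cntrl:]]*)
      echo 'reason contains control characters' >&2
      return 1
      ;;
  esac

  # Escape backslashes first, then double quotes.
  escaped=$(printf '%s' "$reason" | sed 's/\\/\\\\/g; s/"/\\"/g')
  printf '{"reason": "%s"}' "$escaped"
}

# Hypothetical helper: rotate the token and record why.
# Assumption: the body is JSON, hence the content-type header.
rotate_with_reason() {
  body=$(rotate_body "$1") || return 1
  curl "https://api.anthropic.com/v1/organizations/tunnels/$TUNNEL_ID/rotate_token" \
      -X POST \
      -H 'anthropic-version: 2026-10-21' \
      -H 'anthropic-beta: mcp-tunnels-2026-05-19' \
      -H "Authorization: Bearer $ANTHROPIC_API_KEY" \
      -H 'content-type: application/json' \
      -d "$body"
}
```

For example, `rotate_with_reason 'Scheduled rotation'`. For multi-line or untrusted text, a dedicated JSON tool such as `jq` is a sturdier way to build the body.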

## Returns

- `BetaOrganizationTunnelToken object`

  - `type: "tunnel_token"`

    Object type. Always `tunnel_token` for Tunnel Tokens.

    default: tunnel_token

  - `id: string`

    Stable identifier for the current token value. Changes when the token is
    rotated.

  - `tunnel_token: string`

    The tunnel's connection token.
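
Since `id` changes on rotation, comparing it with a previously saved value is one way to confirm that a response carries a new token without comparing or logging the secret itself. This sketch assumes a flat response object whose string values contain no escaped quotes; `json_field` and `new_token_from` are hypothetical names.

```bash
# Hypothetical helper: print a string field from a flat JSON object.
# Assumption: values contain no escaped double quotes.
# Usage: json_field NAME JSON
json_field() {
  printf '%s' "$2" | tr -d '\n' |
    sed -n "s/.*\"$1\"[[:space:]]*:[[:space:]]*\"\([^\"]*\)\".*/\1/p"
}

# Hypothetical helper: print tunnel_token only if id differs from PREVIOUS_ID.
# Usage: new_token_from PREVIOUS_ID RESPONSE_JSON
new_token_from() {
  new_id=$(json_field id "$2")
  if [ -z "$new_id" ] || [ "$new_id" = "$1" ]; then
    echo 'response does not contain a new token id' >&2
    return 1
  fi
  json_field tunnel_token "$2"
}
```

The `sed` pattern keeps the example free of dependencies; a real JSON parser such as `jq` is safer for production use.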

## Errors

In addition to the codes listed here, any method can return the general [HTTP errors](https://platform.claude.com/docs/en/api/errors?sdk=http).

Each code below is the value of `error.details.error_code` in the response body.

- `sandbox_egress_restricted` (HTTP status 403)

  The request came from a Claude sandbox with restricted network access, and such sandboxes cannot call this endpoint. Send the request from outside the sandbox, or from a sandbox with unrestricted network access.
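
A script can use `error_code` to tell this failure apart from other responses. The following is a rough sketch: `classify_response` and the labels it prints are hypothetical, and it assumes the key `error_code` appears at most once in the body.

```bash
# Hypothetical helper: map an HTTP status and body to a short label.
# Assumption: "error_code" occurs at most once in the body.
# Usage: classify_response HTTP_STATUS BODY
classify_response() {
  http_status=$1

  # Extract error.details.error_code; empty if the key is absent.
  error_code=$(printf '%s' "$2" | tr -d '\n' |
    sed -n 's/.*"error_code"[[:space:]]*:[[:space:]]*"\([^"]*\)".*/\1/p')

  case "$http_status:$error_code" in
    200:*)
      echo 'ok'
      ;;
    403:sandbox_egress_restricted)
      # Resending from the same sandbox will not help.
      echo 'resend-from-unrestricted-network'
      ;;
    *)
      # Anything else falls under the general HTTP errors.
      echo 'general-http-error'
      ;;
  esac
}
```

With curl, `-o response.json -w '%{http_code}'` writes the body to a file and prints the status, which supplies both arguments.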

## Example

```bash
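# TUNNEL_ID: ID of the tunnel whose token is rotated.
# ANTHROPIC_API_KEY: bearer credential with the org:manage_tunnels scope.
curl "https://api.anthropic.com/v1/organizations/tunnels/$TUNNEL_ID/rotate_token" \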
    -X POST \
    -H 'anthropic-version: 2026-10-21' \
    -H 'anthropic-beta: mcp-tunnels-2026-05-19' \
    -H "Authorization: Bearer $ANTHROPIC_API_KEY"
```

### Response (200)

```json
{
  "id": "ttkn_bb97000eaec162831399ca9b6684a4fdf5be49ace5683057b017aab5c87e19e0",
  "tunnel_token": "eyJhIjoiRVhBTVBMRSIsInQiOiJFWEFNUExFIiwicyI6IkVYQU1QTEUifQ==",
  "type": "tunnel_token"
}
```