---
title: Rules
url: https://platform.claude.com/docs/en/api/beta/organization/federation/rules
---

# Rules

## Create Federation Rule

**POST** `/v1/organizations/federation_rules`

**Requires an OAuth access token with the `org:admin` scope**, from `ant auth login --scope org:admin` or a workload identity federation rule; Admin API keys are not accepted. See [Manage WIF with the Admin API](https://platform.claude.com/docs/en/manage-claude/wif-admin-api?sdk=http).

Create a federation rule owned by your organization.

The referenced issuer and the target service account must already exist
in the same organization; invalid references are rejected with a 400
error. The workspace reference is also validated.

Workspace membership is not checked at rule creation. Instead, token
exchange resolves a single enabled workspace per call and is rejected
unless the target service account is a member of that workspace (the
service account is implicitly a member of the default workspace).

Rules on well-known shared issuers (GitHub Actions, GitLab, Buildkite,
Terraform Cloud, Google) must constrain tenant identity via an
identity-bearing claim, a tenant-pinning subject prefix (such as
`repo:YOUR_ORG/...`), or a CEL condition referencing one of those
identity claims (e.g. `claims.repository_owner`).

With an OAuth token, you can manage rules whose `oauth_scope` is
`workspace:developer` or `workspace:inference`. For other scopes, you may
need a Console session. See
[Permissions and constraints](https://platform.claude.com/docs/en/manage-claude/wif-admin-api?sdk=http#permissions-and-constraints).
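
As a minimal sketch, the three ways of constraining tenant identity might look like the following `match` objects for a GitHub Actions issuer. The organization name `my-org` and the shell variable names are hypothetical placeholders.

```bash
# Hypothetical organization name; replace with your own.
ORG='my-org'

# 1. Identity-bearing claim: exact string match on a top-level claim.
MATCH_CLAIM=$(printf '{"claims": {"repository_owner": "%s"}}' "$ORG")

# 2. Tenant-pinning subject prefix: the trailing * makes it a prefix match.
MATCH_PREFIX=$(printf '{"subject_prefix": "repo:%s/*"}' "$ORG")

# 3. CEL condition referencing an identity claim (inner quotes escaped for JSON).
MATCH_CEL=$(printf '{"condition": "claims.repository_owner == \\"%s\\""}' "$ORG")

printf '%s\n' "$MATCH_CLAIM" "$MATCH_PREFIX" "$MATCH_CEL"
```

Any one of these could serve as the `match` value in the request body. When several matcher fields are populated, all of them must pass.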

### Headers

- `"anthropic-version": optional string`

  The version of the Claude API you want to use.

  Read more about [versioning and our version history](https://platform.claude.com/docs/en/api/versioning?sdk=http).

- `"anthropic-beta": optional array of AnthropicBeta`

  Optional header to specify the beta version(s) you want to use.

  - `string`

  - `"computer-use-2024-10-22"`

  - `"computer-use-2025-01-24"`

  - `"output-128k-2025-02-19"`

  - `"mcp-client-2025-04-04"`

  - `"mcp-client-2025-11-20"`

  - `"dev-full-thinking-2025-05-14"`

  - `"interleaved-thinking-2025-05-14"`

  - `"code-execution-2025-05-22"`

  - `"context-1m-2025-08-07"`

  - `"context-management-2025-06-27"`

  - `"model-context-window-exceeded-2025-08-26"`

  - `"fast-mode-2026-02-01"`

  - `"output-300k-2026-03-24"`

  - `"user-profiles-2026-03-24"`

  - `"user-profiles-2026-08-18"`

  - `"user-profiles-2026-09-04"`

  - `"advisor-tool-2026-03-01"`

  - `"managed-agents-2026-04-01"`

  - `"dreaming-2026-04-21"`

  - `"thinking-token-count-2026-05-13"`

  - `"server-side-fallback-2026-06-01"`

  - `"server-side-fallback-2026-07-01"`

  - `"fallback-credit-2026-06-01"`

  - `"fallback-credit-2026-07-01"`

  - `"agent-memory-2026-07-22"`

  - `"mid-conversation-tool-changes-2026-07-01"`

  - `"compact-2026-01-12"`

  - `"computer-use-2025-11-24"`

  - `"mcp-tunnels-2026-06-22"`

  - `"structured-outputs-2025-11-13"`

  - `"task-budgets-2026-03-13"`

  - `"thinking-display-updates-2026-08-18"`

  - `"mid-conversation-output-config-2026-07-01"`

  - `"thinking-binding-controls-2026-08-01"`

  - `"mid-conversation-system-clear-at-2026-08-21"`

  - `"compact-2026-09-04"`

  - `"inline-tools-2026-09-15"`

  - `"mcp-client-2026-09-15"`

  - `"ce-plugins-2026-09-01"`

  - `"spend-limit-reads-2026-09-26"`

  - `"telemetry-destinations-2026-08-11"`

  - `"webhooks-2026-10-07"`

  - `"admin-user-sign-out-2026-10-08"`

  - `"message-threads-2026-08-12"`

  - `"analytics-usage-cost-2026-08-24"`

  - `"experimental-claude-tag-2026-10-21"`

  - `"admin-ip-allowlist-2026-10-22"`

  - `"ce-claude-code-managed-settings-2026-10-06"`

  - `"ce-connectors-2026-09-16"`

  - `"ce-project-tags-2026-10-09"`

  - `"efs-2026-10-01"`

  - `"google-managed-data-controls-2026-09-01"`

  - `"mcp-client-2026-11-21"`

  - `"platform-efs-attestation-2026-11-05"`

  - `"resumption-2026-10-08"`

  - `"thinking-display-titles-2026-12-01"`

  - `"user-profiles-billing-2026-10-01"`

### Body parameters

- `issuer_id: string`

  Tagged ID of the federation issuer.

- `match: BetaFederationRuleMatch`

  Conditions the verified JWT must satisfy for this rule to apply. At least one of `subject_prefix` (other than a wildcard-only value like `*`), `claims`, or `condition` is required; `audience` alone is not sufficient, and neither is an `iss` entry in `claims` that equals the issuer's own `issuer_url`.

  - `audience: optional string or null`

    Exact match against the `aud` claim (any element, if `aud` is an array). When this field is omitted, the JWT's `aud` must still equal Anthropic's expected audience for the issuer; setting this field overrides that default.

    maxLength: 1024

  - `claims: optional map[string] or null`

    Exact-match `{claim: value}` pairs against top-level claims. Only string-valued claims can be matched; use `condition` for non-string claims.

  - `condition: optional string or null`

    CEL expression over claims for logic the structural fields can't express. Must evaluate to a boolean and may reference only the `claims` variable; a constant-true expression (such as `true`) is rejected with 400.

    maxLength: 4096

  - `subject_prefix: optional string or null`

    Match the verified JWT `sub` claim. Exact match unless the value ends with `*`, in which case it is a prefix match. Example: `repo:my-org/my-repo:ref:refs/heads/main`.

    maxLength: 1024

- `name: string`

  Slug identifier (lowercase letters, digits, and hyphens). Must be unique within the organization; a duplicate name returns 409.

  minLength: 1, maxLength: 255

- `oauth_scope: string`

  Space-separated OAuth scopes. With an OAuth token, you can set `workspace:developer` or `workspace:inference`. To set other scopes, such as `org:admin`, you may need a Console session. See [Permissions and constraints](https://platform.claude.com/docs/en/manage-claude/wif-admin-api?sdk=http#permissions-and-constraints).

  minLength: 1

- `target: BetaServiceAccountTarget`

  Identity that tokens minted via this rule act as. Currently always a `service_account` target.

  - `type: "service_account"`

  - `service_account_id: string`

    Tagged ID of the service account to mint tokens for.

  - `service_account_name: optional string or null`

    Service account's display name at read time. Ignored on writes.

- `applies_to_all_workspaces: optional boolean`

  When true, enable this rule for every workspace in the org (including workspaces created later).

- `attributes: optional map[string] or null`

  CEL expressions `{name: expr}` extracting named values from claims. Not yet supported; any non-empty value is rejected with 400.

- `description: optional string or null`

  Optional free-text description.

  maxLength: 2000

- `token_lifetime_seconds: optional number`

  Lifetime in seconds for access tokens minted via this rule (60-86400). Defaults to 3600 (1h). Minted tokens are capped at `max(60, min(this value, 2 × remaining assertion validity))` seconds.

  minimum: 60, maximum: 86400

- `workspace_id: optional string or null`

  Tagged ID of the workspace to enable this rule for. Required unless `applies_to_all_workspaces` is true. Additional workspaces can be added via the `/federation_rules/{federation_rule_id}/workspaces` sub-resource.
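
The cap described for `token_lifetime_seconds` can be sketched as plain arithmetic. The helper `token_lifetime_cap` is hypothetical (the real calculation happens server-side), and it assumes the remaining assertion validity is expressed in whole seconds.

```bash
# Hypothetical helper: max(60, min(configured, 2 * remaining assertion validity)).
token_lifetime_cap() {
  local configured="$1" remaining="$2" doubled smaller
  doubled=$((2 * remaining))
  smaller=$((configured < doubled ? configured : doubled))
  echo $((smaller > 60 ? smaller : 60))
}

token_lifetime_cap 3600 7200  # 3600: the configured lifetime is the limit
token_lifetime_cap 3600 300   # 600: twice the remaining validity is the limit
token_lifetime_cap 3600 10    # 60: the floor applies
```

A short-lived assertion therefore limits the minted token even when `token_lifetime_seconds` is large.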

### Returns

- `BetaFederationRule object`

  Authorization rule binding an external OIDC identity to Anthropic.

  At token exchange, the rule evaluates its match conditions and mints an
  OAuth access token for the resolved target. The token is scoped to a
  single workspace where the rule is enabled; when the rule is enabled for
  more than one, the caller chooses the workspace at exchange time. For
  rules enabled via `workspace_ids` or `applies_to_all_workspaces`, the
  target service account must be a member of that workspace (it is
  implicitly a member of the default workspace). Rules carrying only the
  legacy `workspace_id` binding do not enforce this membership check.

  - `type: "federation_rule"`

    default: federation_rule

  - `id: string`

    Tagged ID of the federation rule.

  - `applies_to_all_workspaces: boolean`

    When true, this rule is enabled for every workspace in the org (including ones created after the rule). `workspace_ids` is ignored at exchange time.

  - `archived_at: string or null`

    If set, this rule is archived and rejects token exchange.

    format: date-time

  - `archived_by_actor_id: string or null`

    Tagged ID (`user_`/`svac_`) of the actor that archived this rule.

  - `attributes: map[string] or null`

    CEL expressions extracting named values from claims. Not yet supported; always null.

  - `created_at: string`

    When this rule was created.

    format: date-time

  - `created_by_actor_id: string or null`

    Tagged ID (`user_`/`svac_`) of the actor that created this rule.

  - `description: string or null`

    Optional free-text description.

  - `issuer_id: string`

    Tagged ID of the issuer whose tokens this rule accepts.

  - `issuer_name: string or null`

    Issuer's display name at read time.

  - `match: BetaFederationRuleMatch`

    Conditions the verified JWT must satisfy for this rule to apply. All populated matcher fields must pass.

    - `audience: optional string or null`

      Exact match against the `aud` claim (any element, if `aud` is an array). When this field is omitted, the JWT's `aud` must still equal Anthropic's expected audience for the issuer; setting this field overrides that default.

      maxLength: 1024

    - `claims: optional map[string] or null`

      Exact-match `{claim: value}` pairs against top-level claims. Only string-valued claims can be matched; use `condition` for non-string claims.

    - `condition: optional string or null`

      CEL expression over claims for logic the structural fields can't express. Must evaluate to a boolean and may reference only the `claims` variable; a constant-true expression (such as `true`) is rejected with 400.

      maxLength: 4096

    - `subject_prefix: optional string or null`

      Match the verified JWT `sub` claim. Exact match unless the value ends with `*`, in which case it is a prefix match. Example: `repo:my-org/my-repo:ref:refs/heads/main`.

      maxLength: 1024

  - `name: string`

    Admin-chosen slug identifier.

  - `oauth_scope: string`

    Space-separated OAuth scopes granted on the minted token.

  - `target: BetaServiceAccountTarget`

    What this rule targets. Check `type` before reading the other fields. Tokens minted via a rule whose target `type` is `service_account` act as that service account.

    - `type: "service_account"`

    - `service_account_id: string`

      Tagged ID of the service account to mint tokens for.

    - `service_account_name: optional string or null`

      Service account's display name at read time. Ignored on writes.

  - `token_lifetime_seconds: number`

    Lifetime in seconds of access tokens minted via this rule. Minted tokens are capped at `max(60, min(this value, 2 × remaining assertion validity))` seconds.

  - `updated_at: string`

    When this rule was last updated.

    format: date-time

  - `updated_by_actor_id: string or null`

    Tagged ID (`user_`/`svac_`) of the actor that last updated this rule.

  - `workspace_id: string or null`

    Legacy single-workspace binding. Prefer `workspace_ids` and the `/federation_rules/{federation_rule_id}/workspaces` sub-resource for managing workspace enablement.

  - `workspace_ids: array of string`

    Tagged IDs of the workspaces this rule is enabled for. May be empty for older rules that only carry the legacy `workspace_id` binding. Ignored at exchange time when `applies_to_all_workspaces` is true (the list may still be non-empty).
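
The exact-versus-prefix behavior of `match.subject_prefix` can be approximated locally to sanity-check a value before you rely on it. The helper `subject_matches` is hypothetical, and it assumes that only a trailing `*` is special, with any other `*` compared literally.

```bash
# Hypothetical helper: succeeds when the JWT `sub` satisfies `subject_prefix`.
subject_matches() {
  local pattern="$1" sub="$2" prefix
  case "$pattern" in
    *\*)
      # Trailing *: drop it and compare the rest as a literal prefix.
      prefix="${pattern%?}"
      case "$sub" in
        "$prefix"*) return 0 ;;
        *) return 1 ;;
      esac
      ;;
    *)
      # No trailing *: exact match (assumption: other * characters are literal).
      [ "$sub" = "$pattern" ]
      ;;
  esac
}

SUB='repo:my-org/my-repo:ref:refs/heads/main'
subject_matches 'repo:my-org/*' "$SUB" && echo 'match'              # match
subject_matches 'repo:my-org/my-repo' "$SUB" || echo 'no match'     # no match
```

Keeping the `/` before the `*` matters: `repo:my-org*` would also accept a subject from an organization named, for example, `my-org-other`.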

### Errors

Any method can also return the general [HTTP errors](https://platform.claude.com/docs/en/api/errors?sdk=http).

Each code below is the value of `error.details.error_code` in the response body.

- `sandbox_egress_restricted` (HTTP status 403)

  The request came from a Claude sandbox with restricted network access, which is not allowed to make this request. Send it from outside the sandbox, or from a sandbox with unrestricted network access.
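
One way a script might branch on this code is sketched here. The helper `explain_error` and its messages are hypothetical, the sample body is trimmed to the documented `error.details.error_code` path only, and the `sed` extraction assumes the key and its value appear on the same line.

```bash
# Hypothetical helper: reads an error body on stdin and prints a hint.
explain_error() {
  local code
  # Assumption: "error_code" and its value are on one line of the body.
  code=$(sed -n 's/.*"error_code"[[:space:]]*:[[:space:]]*"\([^"]*\)".*/\1/p')
  case "$code" in
    sandbox_egress_restricted) echo 'retry from outside the restricted sandbox' ;;
    *) echo 'see the general HTTP errors' ;;
  esac
}

# Trimmed sample body; a real response may carry additional fields.
printf '%s\n' '{"error": {"details": {"error_code": "sandbox_egress_restricted"}}}' \
  | explain_error  # retry from outside the restricted sandbox
```

Where `jq` is available, `jq -r '.error.details.error_code'` is a more robust way to read the value.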

### Example

```bash
curl https://api.anthropic.com/v1/organizations/federation_rules \
    -H 'Content-Type: application/json' \
    -H 'anthropic-version: 2026-10-21' \
    -H "Authorization: Bearer $ANTHROPIC_API_KEY" \
    -d '{
          "issuer_id": "fdis_01SDCCSbTxrXDpWc1phhtcfK",
          "match": {
            "claims": {
              "event_name": "push",
              "ref": "refs/heads/main",
              "repository_id": "123456789",
              "repository_owner_id": "987654321"
            }
          },
          "name": "prod-deploy-pipeline",
          "oauth_scope": "workspace:developer",
          "target": {
            "service_account_id": "svac_01SDCCSbTxrXDpWc1phhtcfK",
            "type": "service_account"
          },
          "workspace_id": "wrkspc_01AbCdEfGhJkLmNpQrStUvWx"
        }'
```

#### Response (200)

```json
{
  "id": "fdrl_01SDCCSbTxrXDpWc1phhtcfK",
  "applies_to_all_workspaces": true,
  "archived_at": "2019-12-27T18:11:19.117Z",
  "archived_by_actor_id": "archived_by_actor_id",
  "attributes": {
    "foo": "string"
  },
  "created_at": "2024-10-30T23:58:27.427722Z",
  "created_by_actor_id": "created_by_actor_id",
  "description": "description",
  "issuer_id": "issuer_id",
  "issuer_name": "issuer_name",
  "match": {
    "audience": "audience",
    "claims": {
      "foo": "string"
    },
    "condition": "condition",
    "subject_prefix": "subject_prefix"
  },
  "name": "prod-deploy-pipeline",
  "oauth_scope": "oauth_scope",
  "target": {
    "service_account_id": "svac_01SDCCSbTxrXDpWc1phhtcfK",
    "type": "service_account",
    "service_account_name": "service_account_name"
  },
  "token_lifetime_seconds": 0,
  "type": "federation_rule",
  "updated_at": "2024-10-30T23:58:27.427722Z",
  "updated_by_actor_id": "updated_by_actor_id",
  "workspace_id": "workspace_id",
  "workspace_ids": [
    "string"
  ]
}
```
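
A possible variant of the create request enables the rule for every workspace, which makes `workspace_id` unnecessary. The function name, the rule name, the subject, the 900-second lifetime, and the `ANTHROPIC_AUTH_TOKEN` variable (assumed to hold an `org:admin` OAuth token) are illustrative choices.

```bash
# Hypothetical wrapper. $1 = issuer ID, $2 = service account ID.
# Assumption: ANTHROPIC_AUTH_TOKEN holds an OAuth token with the org:admin scope.
create_org_wide_rule() {
  curl -sS https://api.anthropic.com/v1/organizations/federation_rules \
      -H 'Content-Type: application/json' \
      -H 'anthropic-version: 2026-10-21' \
      -H "Authorization: Bearer $ANTHROPIC_AUTH_TOKEN" \
      -d @- <<EOF
{
  "issuer_id": "$1",
  "match": {"subject_prefix": "repo:my-org/my-repo:ref:refs/heads/main"},
  "name": "main-branch-inference",
  "oauth_scope": "workspace:inference",
  "target": {"type": "service_account", "service_account_id": "$2"},
  "applies_to_all_workspaces": true,
  "token_lifetime_seconds": 900
}
EOF
}

# Usage:
# create_org_wide_rule fdis_01SDCCSbTxrXDpWc1phhtcfK svac_01SDCCSbTxrXDpWc1phhtcfK
```

The service account still has to be a member of whichever workspace is chosen at exchange time.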

## List Federation Rules

**GET** `/v1/organizations/federation_rules`

**Requires an OAuth access token with the `org:admin` scope**, from `ant auth login --scope org:admin` or a workload identity federation rule; Admin API keys are not accepted. See [Manage WIF with the Admin API](https://platform.claude.com/docs/en/manage-claude/wif-admin-api?sdk=http).

List federation rules in your organization.

Optionally filter by issuer with `issuer_id`. Archived rules are excluded
unless `include_archived=true`.

### Query parameters

- `include_archived: optional boolean`

  Include archived rules. Defaults to false.

  default: false

- `issuer_id: optional string`

  Filter to rules referencing this federation issuer.

- `limit: optional number`

  Number of results per page.

  default: 20, minimum: 1, maximum: 100

- `page: optional string`

  Opaque cursor from a previous response's `next_page`.
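
A minimal sketch combining these query parameters to fetch one page of an issuer's rules, archived ones included. The function name is hypothetical, and `ANTHROPIC_AUTH_TOKEN` is assumed to hold an `org:admin` OAuth token.

```bash
# Hypothetical wrapper. $1 = issuer ID to filter by.
# Assumption: ANTHROPIC_AUTH_TOKEN holds an OAuth token with the org:admin scope.
list_rules_for_issuer() {
  # -G sends the data arguments as a query string on a GET request.
  curl -sS -G https://api.anthropic.com/v1/organizations/federation_rules \
      -H 'anthropic-version: 2026-10-21' \
      -H "Authorization: Bearer $ANTHROPIC_AUTH_TOKEN" \
      --data-urlencode "issuer_id=$1" \
      -d include_archived=true \
      -d limit=100
}

# Usage:
# list_rules_for_issuer fdis_01SDCCSbTxrXDpWc1phhtcfK
```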

### Headers

- `"anthropic-version": optional string`

  The version of the Claude API you want to use.

  Read more about [versioning and our version history](https://platform.claude.com/docs/en/api/versioning?sdk=http).

- `"anthropic-beta": optional array of AnthropicBeta`

  Optional header to specify the beta version(s) you want to use.

  - `string`

  - `"computer-use-2024-10-22"`

  - `"computer-use-2025-01-24"`

  - `"output-128k-2025-02-19"`

  - `"mcp-client-2025-04-04"`

  - `"mcp-client-2025-11-20"`

  - `"dev-full-thinking-2025-05-14"`

  - `"interleaved-thinking-2025-05-14"`

  - `"code-execution-2025-05-22"`

  - `"context-1m-2025-08-07"`

  - `"context-management-2025-06-27"`

  - `"model-context-window-exceeded-2025-08-26"`

  - `"fast-mode-2026-02-01"`

  - `"output-300k-2026-03-24"`

  - `"user-profiles-2026-03-24"`

  - `"user-profiles-2026-08-18"`

  - `"user-profiles-2026-09-04"`

  - `"advisor-tool-2026-03-01"`

  - `"managed-agents-2026-04-01"`

  - `"dreaming-2026-04-21"`

  - `"thinking-token-count-2026-05-13"`

  - `"server-side-fallback-2026-06-01"`

  - `"server-side-fallback-2026-07-01"`

  - `"fallback-credit-2026-06-01"`

  - `"fallback-credit-2026-07-01"`

  - `"agent-memory-2026-07-22"`

  - `"mid-conversation-tool-changes-2026-07-01"`

  - `"compact-2026-01-12"`

  - `"computer-use-2025-11-24"`

  - `"mcp-tunnels-2026-06-22"`

  - `"structured-outputs-2025-11-13"`

  - `"task-budgets-2026-03-13"`

  - `"thinking-display-updates-2026-08-18"`

  - `"mid-conversation-output-config-2026-07-01"`

  - `"thinking-binding-controls-2026-08-01"`

  - `"mid-conversation-system-clear-at-2026-08-21"`

  - `"compact-2026-09-04"`

  - `"inline-tools-2026-09-15"`

  - `"mcp-client-2026-09-15"`

  - `"ce-plugins-2026-09-01"`

  - `"spend-limit-reads-2026-09-26"`

  - `"telemetry-destinations-2026-08-11"`

  - `"webhooks-2026-10-07"`

  - `"admin-user-sign-out-2026-10-08"`

  - `"message-threads-2026-08-12"`

  - `"analytics-usage-cost-2026-08-24"`

  - `"experimental-claude-tag-2026-10-21"`

  - `"admin-ip-allowlist-2026-10-22"`

  - `"ce-claude-code-managed-settings-2026-10-06"`

  - `"ce-connectors-2026-09-16"`

  - `"ce-project-tags-2026-10-09"`

  - `"efs-2026-10-01"`

  - `"google-managed-data-controls-2026-09-01"`

  - `"mcp-client-2026-11-21"`

  - `"platform-efs-attestation-2026-11-05"`

  - `"resumption-2026-10-08"`

  - `"thinking-display-titles-2026-12-01"`

  - `"user-profiles-billing-2026-10-01"`

### Returns

- `data: array of BetaFederationRule`

  - `type: "federation_rule"`

    default: federation_rule

  - `id: string`

    Tagged ID of the federation rule.

  - `applies_to_all_workspaces: boolean`

    When true, this rule is enabled for every workspace in the org (including ones created after the rule). `workspace_ids` is ignored at exchange time.

  - `archived_at: string or null`

    If set, this rule is archived and rejects token exchange.

    format: date-time

  - `archived_by_actor_id: string or null`

    Tagged ID (`user_`/`svac_`) of the actor that archived this rule.

  - `attributes: map[string] or null`

    CEL expressions extracting named values from claims. Not yet supported; always null.

  - `created_at: string`

    When this rule was created.

    format: date-time

  - `created_by_actor_id: string or null`

    Tagged ID (`user_`/`svac_`) of the actor that created this rule.

  - `description: string or null`

    Optional free-text description.

  - `issuer_id: string`

    Tagged ID of the issuer whose tokens this rule accepts.

  - `issuer_name: string or null`

    Issuer's display name at read time.

  - `match: BetaFederationRuleMatch`

    Conditions the verified JWT must satisfy for this rule to apply. All populated matcher fields must pass.

    - `audience: optional string or null`

      Exact match against the `aud` claim (any element, if `aud` is an array). When this field is omitted, the JWT's `aud` must still equal Anthropic's expected audience for the issuer; setting this field overrides that default.

      maxLength: 1024

    - `claims: optional map[string] or null`

      Exact-match `{claim: value}` pairs against top-level claims. Only string-valued claims can be matched; use `condition` for non-string claims.

    - `condition: optional string or null`

      CEL expression over claims for logic the structural fields can't express. Must evaluate to a boolean and may reference only the `claims` variable; a constant-true expression (such as `true`) is rejected with 400.

      maxLength: 4096

    - `subject_prefix: optional string or null`

      Match the verified JWT `sub` claim. Exact match unless the value ends with `*`, in which case it is a prefix match. Example: `repo:my-org/my-repo:ref:refs/heads/main`.

      maxLength: 1024

  - `name: string`

    Admin-chosen slug identifier.

  - `oauth_scope: string`

    Space-separated OAuth scopes granted on the minted token.

  - `target: BetaServiceAccountTarget`

    What this rule targets. Check `type` before reading the other fields. Tokens minted via a rule whose target `type` is `service_account` act as that service account.

    - `type: "service_account"`

    - `service_account_id: string`

      Tagged ID of the service account to mint tokens for.

    - `service_account_name: optional string or null`

      Service account's display name at read time. Ignored on writes.

  - `token_lifetime_seconds: number`

    Lifetime in seconds of access tokens minted via this rule. Minted tokens are capped at `max(60, min(this value, 2 × remaining assertion validity))` seconds.

  - `updated_at: string`

    When this rule was last updated.

    format: date-time

  - `updated_by_actor_id: string or null`

    Tagged ID (`user_`/`svac_`) of the actor that last updated this rule.

  - `workspace_id: string or null`

    Legacy single-workspace binding. Prefer `workspace_ids` and the `/federation_rules/{federation_rule_id}/workspaces` sub-resource for managing workspace enablement.

  - `workspace_ids: array of string`

    Tagged IDs of the workspaces this rule is enabled for. May be empty for older rules that only carry the legacy `workspace_id` binding. Ignored at exchange time when `applies_to_all_workspaces` is true (the list may still be non-empty).

- `next_page: string or null`

  Opaque cursor for the next page, or null if there are no more results.

### Example

```bash
curl https://api.anthropic.com/v1/organizations/federation_rules \
    -H 'anthropic-version: 2026-10-21' \
    -H "Authorization: Bearer $ANTHROPIC_API_KEY"
```

#### Response (200)

```json
{
  "data": [
    {
      "id": "fdrl_01SDCCSbTxrXDpWc1phhtcfK",
      "applies_to_all_workspaces": true,
      "archived_at": "2019-12-27T18:11:19.117Z",
      "archived_by_actor_id": "archived_by_actor_id",
      "attributes": {
        "foo": "string"
      },
      "created_at": "2024-10-30T23:58:27.427722Z",
      "created_by_actor_id": "created_by_actor_id",
      "description": "description",
      "issuer_id": "issuer_id",
      "issuer_name": "issuer_name",
      "match": {
        "audience": "audience",
        "claims": {
          "foo": "string"
        },
        "condition": "condition",
        "subject_prefix": "subject_prefix"
      },
      "name": "prod-deploy-pipeline",
      "oauth_scope": "oauth_scope",
      "target": {
        "service_account_id": "svac_01SDCCSbTxrXDpWc1phhtcfK",
        "type": "service_account",
        "service_account_name": "service_account_name"
      },
      "token_lifetime_seconds": 0,
      "type": "federation_rule",
      "updated_at": "2024-10-30T23:58:27.427722Z",
      "updated_by_actor_id": "updated_by_actor_id",
      "workspace_id": "workspace_id",
      "workspace_ids": [
        "string"
      ]
    }
  ],
  "next_page": "next_page"
}
```
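
To walk every page, feed each response's `next_page` back in as `page` until it is null. The sketch below uses a hypothetical function name, assumes `ANTHROPIC_AUTH_TOKEN` holds an `org:admin` OAuth token, and assumes the cursor contains no escaped quotes so that a simple `sed` extraction is enough.

```bash
# Hypothetical wrapper: prints the raw JSON body of every page.
# Assumption: ANTHROPIC_AUTH_TOKEN holds an OAuth token with the org:admin scope.
list_all_rules() {
  local page='' body
  while :; do
    # -f makes curl fail on HTTP errors; `page` is sent only once a cursor exists.
    body=$(curl -fsS -G https://api.anthropic.com/v1/organizations/federation_rules \
        -H 'anthropic-version: 2026-10-21' \
        -H "Authorization: Bearer $ANTHROPIC_AUTH_TOKEN" \
        -d limit=100 \
        ${page:+--data-urlencode "page=$page"}) || return 1
    printf '%s\n' "$body"
    # A null next_page does not match the pattern, leaving `page` empty.
    # Assumption: the cursor contains no escaped quotes.
    page=$(printf '%s\n' "$body" \
      | sed -n 's/.*"next_page"[[:space:]]*:[[:space:]]*"\([^"]*\)".*/\1/p')
    [ -n "$page" ] || break
  done
}

# Usage:
# list_all_rules > rules.json
```

Because the cursor is opaque, the loop passes it back unchanged and URL-encodes it rather than parsing it.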

## Get Federation Rule

**GET** `/v1/organizations/federation_rules/{federation_rule_id}`

**Requires an OAuth access token with the `org:admin` scope**, from `ant auth login --scope org:admin` or a workload identity federation rule; Admin API keys are not accepted. See [Manage WIF with the Admin API](https://platform.claude.com/docs/en/manage-claude/wif-admin-api?sdk=http).

Retrieve a federation rule by its ID (`fdrl_...`).

### Path parameters

- `federation_rule_id: string`

  ID of the federation rule.

### Headers

- `"anthropic-version": optional string`

  The version of the Claude API you want to use.

  Read more about [versioning and our version history](https://platform.claude.com/docs/en/api/versioning?sdk=http).

- `"anthropic-beta": optional array of AnthropicBeta`

  Optional header to specify the beta version(s) you want to use.

  - `string`

  - `"computer-use-2024-10-22"`

  - `"computer-use-2025-01-24"`

  - `"output-128k-2025-02-19"`

  - `"mcp-client-2025-04-04"`

  - `"mcp-client-2025-11-20"`

  - `"dev-full-thinking-2025-05-14"`

  - `"interleaved-thinking-2025-05-14"`

  - `"code-execution-2025-05-22"`

  - `"context-1m-2025-08-07"`

  - `"context-management-2025-06-27"`

  - `"model-context-window-exceeded-2025-08-26"`

  - `"fast-mode-2026-02-01"`

  - `"output-300k-2026-03-24"`

  - `"user-profiles-2026-03-24"`

  - `"user-profiles-2026-08-18"`

  - `"user-profiles-2026-09-04"`

  - `"advisor-tool-2026-03-01"`

  - `"managed-agents-2026-04-01"`

  - `"dreaming-2026-04-21"`

  - `"thinking-token-count-2026-05-13"`

  - `"server-side-fallback-2026-06-01"`

  - `"server-side-fallback-2026-07-01"`

  - `"fallback-credit-2026-06-01"`

  - `"fallback-credit-2026-07-01"`

  - `"agent-memory-2026-07-22"`

  - `"mid-conversation-tool-changes-2026-07-01"`

  - `"compact-2026-01-12"`

  - `"computer-use-2025-11-24"`

  - `"mcp-tunnels-2026-06-22"`

  - `"structured-outputs-2025-11-13"`

  - `"task-budgets-2026-03-13"`

  - `"thinking-display-updates-2026-08-18"`

  - `"mid-conversation-output-config-2026-07-01"`

  - `"thinking-binding-controls-2026-08-01"`

  - `"mid-conversation-system-clear-at-2026-08-21"`

  - `"compact-2026-09-04"`

  - `"inline-tools-2026-09-15"`

  - `"mcp-client-2026-09-15"`

  - `"ce-plugins-2026-09-01"`

  - `"spend-limit-reads-2026-09-26"`

  - `"telemetry-destinations-2026-08-11"`

  - `"webhooks-2026-10-07"`

  - `"admin-user-sign-out-2026-10-08"`

  - `"message-threads-2026-08-12"`

  - `"analytics-usage-cost-2026-08-24"`

  - `"experimental-claude-tag-2026-10-21"`

  - `"admin-ip-allowlist-2026-10-22"`

  - `"ce-claude-code-managed-settings-2026-10-06"`

  - `"ce-connectors-2026-09-16"`

  - `"ce-project-tags-2026-10-09"`

  - `"efs-2026-10-01"`

  - `"google-managed-data-controls-2026-09-01"`

  - `"mcp-client-2026-11-21"`

  - `"platform-efs-attestation-2026-11-05"`

  - `"resumption-2026-10-08"`

  - `"thinking-display-titles-2026-12-01"`

  - `"user-profiles-billing-2026-10-01"`

### Returns

- `BetaFederationRule object`

  Authorization rule binding an external OIDC identity to Anthropic.

  At token exchange, the rule evaluates its match conditions and mints an
  OAuth access token for the resolved target. The token is scoped to a
  single workspace where the rule is enabled; when the rule is enabled for
  more than one, the caller chooses the workspace at exchange time. For
  rules enabled via `workspace_ids` or `applies_to_all_workspaces`, the
  target service account must be a member of that workspace (it is
  implicitly a member of the default workspace). Rules carrying only the
  legacy `workspace_id` binding do not enforce this membership check.

  - `type: "federation_rule"`

    default: federation_rule

  - `id: string`

    Tagged ID of the federation rule.

  - `applies_to_all_workspaces: boolean`

    When true, this rule is enabled for every workspace in the org (including ones created after the rule). `workspace_ids` is ignored at exchange time.

  - `archived_at: string or null`

    If set, this rule is archived and rejects token exchange.

    format: date-time

  - `archived_by_actor_id: string or null`

    Tagged ID (`user_`/`svac_`) of the actor that archived this rule.

  - `attributes: map[string] or null`

    CEL expressions extracting named values from claims. Not yet supported; always null.

  - `created_at: string`

    When this rule was created.

    format: date-time

  - `created_by_actor_id: string or null`

    Tagged ID (`user_`/`svac_`) of the actor that created this rule.

  - `description: string or null`

    Optional free-text description.

  - `issuer_id: string`

    Tagged ID of the issuer whose tokens this rule accepts.

  - `issuer_name: string or null`

    Issuer's display name at read time.

  - `match: BetaFederationRuleMatch`

    Conditions the verified JWT must satisfy for this rule to apply. All populated matcher fields must pass.

    - `audience: optional string or null`

      Exact match against the `aud` claim (any element, if `aud` is an array). When this field is omitted, the JWT's `aud` must still equal Anthropic's expected audience for the issuer; setting this field overrides that default.

      maxLength: 1024

    - `claims: optional map[string] or null`

      Exact-match `{claim: value}` pairs against top-level claims. Only string-valued claims can be matched; use `condition` for non-string claims.

    - `condition: optional string or null`

      CEL expression over claims for logic the structural fields can't express. Must evaluate to a boolean and may reference only the `claims` variable; a constant-true expression (such as `true`) is rejected with 400.

      maxLength: 4096

    - `subject_prefix: optional string or null`

      Match the verified JWT `sub` claim. Exact match unless the value ends with `*`, in which case it is a prefix match. Example: `repo:my-org/my-repo:ref:refs/heads/main`.

      maxLength: 1024

  - `name: string`

    Admin-chosen slug identifier.

  - `oauth_scope: string`

    Space-separated OAuth scopes granted on the minted token.

  - `target: BetaServiceAccountTarget`

    What this rule targets. Check `type` before reading the other fields. Tokens minted via a rule whose target `type` is `service_account` act as that service account.

    - `type: "service_account"`

    - `service_account_id: string`

      Tagged ID of the service account to mint tokens for.

    - `service_account_name: optional string or null`

      Service account's display name at read time. Ignored on writes.

  - `token_lifetime_seconds: number`

    Lifetime in seconds of access tokens minted via this rule. Minted tokens are capped at `max(60, min(this value, 2 × remaining assertion validity))` seconds.

  - `updated_at: string`

    When this rule was last updated.

    format: date-time

  - `updated_by_actor_id: string or null`

    Tagged ID (`user_`/`svac_`) of the actor that last updated this rule.

  - `workspace_id: string or null`

    Legacy single-workspace binding. Prefer `workspace_ids` and the `/federation_rules/{federation_rule_id}/workspaces` sub-resource for managing workspace enablement.

  - `workspace_ids: array of string`

    Tagged IDs of the workspaces this rule is enabled for. May be empty for older rules that only carry the legacy `workspace_id` binding. Ignored at exchange time when `applies_to_all_workspaces` is true (the list may still be non-empty).
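
The interplay of `applies_to_all_workspaces`, `workspace_ids`, and the legacy `workspace_id` can be sketched as a local check. The helper and the workspace IDs are hypothetical. `workspace_ids` may be empty for older rules that only carry the legacy `workspace_id` binding, so the helper checks `workspace_id` in that case.

```bash
# Hypothetical helper: succeeds when a rule appears enabled for a workspace.
# Args: workspace, applies_to_all_workspaces, legacy workspace_id, workspace_ids...
rule_enabled_for() {
  local ws="$1" all="$2" legacy="$3" id
  shift 3
  # workspace_ids is ignored when the rule applies to all workspaces.
  if [ "$all" = true ]; then return 0; fi
  # Older rules may carry only the legacy binding, with workspace_ids empty.
  if [ "$#" -eq 0 ]; then
    [ "$ws" = "$legacy" ]
    return
  fi
  for id in "$@"; do
    if [ "$id" = "$ws" ]; then return 0; fi
  done
  return 1
}

rule_enabled_for wrkspc_B false '' wrkspc_A wrkspc_B && echo 'enabled'  # enabled
rule_enabled_for wrkspc_C false '' wrkspc_A || echo 'not enabled'       # not enabled
```

This covers enablement only; archival and service account membership are separate conditions.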

### Example

```bash
curl https://api.anthropic.com/v1/organizations/federation_rules/$FEDERATION_RULE_ID \
    -H 'anthropic-version: 2026-10-21' \
    -H "Authorization: Bearer $ANTHROPIC_API_KEY"
```

#### Response (200)

```json
{
  "id": "fdrl_01SDCCSbTxrXDpWc1phhtcfK",
  "applies_to_all_workspaces": true,
  "archived_at": "2019-12-27T18:11:19.117Z",
  "archived_by_actor_id": "archived_by_actor_id",
  "attributes": {
    "foo": "string"
  },
  "created_at": "2024-10-30T23:58:27.427722Z",
  "created_by_actor_id": "created_by_actor_id",
  "description": "description",
  "issuer_id": "issuer_id",
  "issuer_name": "issuer_name",
  "match": {
    "audience": "audience",
    "claims": {
      "foo": "string"
    },
    "condition": "condition",
    "subject_prefix": "subject_prefix"
  },
  "name": "prod-deploy-pipeline",
  "oauth_scope": "oauth_scope",
  "target": {
    "service_account_id": "svac_01SDCCSbTxrXDpWc1phhtcfK",
    "type": "service_account",
    "service_account_name": "service_account_name"
  },
  "token_lifetime_seconds": 0,
  "type": "federation_rule",
  "updated_at": "2024-10-30T23:58:27.427722Z",
  "updated_by_actor_id": "updated_by_actor_id",
  "workspace_id": "workspace_id",
  "workspace_ids": [
    "string"
  ]
}
```
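
Since an archived rule rejects token exchange, a script might fetch the rule and inspect `archived_at` first. This is a sketch: the function name and exit codes are hypothetical, and `ANTHROPIC_AUTH_TOKEN` is assumed to hold an `org:admin` OAuth token.

```bash
# Hypothetical helper. Exit status: 0 = archived, 1 = active, 2 = request failed.
# Assumption: ANTHROPIC_AUTH_TOKEN holds an OAuth token with the org:admin scope.
rule_is_archived() {
  local body
  body=$(curl -fsS "https://api.anthropic.com/v1/organizations/federation_rules/$1" \
      -H 'anthropic-version: 2026-10-21' \
      -H "Authorization: Bearer $ANTHROPIC_AUTH_TOKEN") || return 2
  # A string value (opening quote) means archived; null does not match.
  printf '%s\n' "$body" | grep -Eq '"archived_at"[[:space:]]*:[[:space:]]*"'
}

# Usage:
# if rule_is_archived "$FEDERATION_RULE_ID"; then echo 'rule is archived'; fi
```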

## Update Federation Rule

**POST** `/v1/organizations/federation_rules/{federation_rule_id}`

**Requires an OAuth access token with the `org:admin` scope**, from `ant auth login --scope org:admin` or a workload identity federation rule; Admin API keys are not accepted. See [Manage WIF with the Admin API](https://platform.claude.com/docs/en/manage-claude/wif-admin-api?sdk=http).

Partially update a federation rule.

`issuer_id` is immutable. `match` and `target` are replaced as whole
objects when set. Referenced service accounts and workspaces must exist
in your organization; invalid references are rejected with a 400 error.
Archived rules cannot be updated: the request returns 400, so create a
new rule instead.

Rules on well-known shared issuers (GitHub Actions, GitLab, Buildkite,
Terraform Cloud, Google) must constrain tenant identity via an
identity-bearing claim, a tenant-pinning subject prefix (such as
`repo:YOUR_ORG/...`), or a CEL condition referencing one of those
identity claims (e.g. `claims.repository_owner`). On these issuers the
requirement is re-checked on every update. If an existing rule's stored
`match` does not yet constrain tenant identity, any update (even a rename
or description change) must also supply a conforming `match` in the same
request.

With an OAuth token, you can manage rules whose `oauth_scope` is
`workspace:developer` or `workspace:inference`. For other scopes, you may
need a Console session. See [Permissions and
constraints](https://platform.claude.com/docs/en/manage-claude/wif-admin-api?sdk=http#permissions-and-constraints).
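
As a minimal sketch of the re-check on shared issuers, the function below renames a rule and sends a tenant-pinning `match` in the same request. It assumes a GitHub Actions issuer; the `rename_rule` helper, the `OAUTH_TOKEN` variable, and the choice of the `main` branch are hypothetical.

```bash
# Hypothetical helper: rename a rule and pin it to one GitHub tenant.
# Assumes OAUTH_TOKEN holds an OAuth access token with the org:admin scope,
# and that the arguments contain no characters that need JSON escaping.
rename_rule() {
  local rule_id="$1" new_name="$2" owner="$3" repo="$4"

  # match replaces the stored object, so send every matcher you want to keep.
  curl "https://api.anthropic.com/v1/organizations/federation_rules/$rule_id" \
      -H 'Content-Type: application/json' \
      -H 'anthropic-version: 2026-10-21' \
      -H "Authorization: Bearer $OAUTH_TOKEN" \
      -d "{
        \"name\": \"$new_name\",
        \"match\": {
          \"subject_prefix\": \"repo:$owner/$repo:ref:refs/heads/main\",
          \"claims\": {\"repository_owner\": \"$owner\"}
        }
      }"
}
```

For example, `rename_rule "$FEDERATION_RULE_ID" prod-deploy-pipeline my-org my-repo`. A matcher left out of the new `match`, such as a previously set `audience`, is not carried over.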

### Path parameters

- `federation_rule_id: string`

  ID of the federation rule to update.

### Headers

- `"anthropic-version": optional string`

  The version of the Claude API you want to use.

  Read more about versioning and our version history [here](https://platform.claude.com/docs/en/api/versioning?sdk=http).

- `"anthropic-beta": optional array of AnthropicBeta`

  Optional header to specify the beta version(s) you want to use.

  - `string`

  - `"computer-use-2024-10-22"`

  - `"computer-use-2025-01-24"`

  - `"output-128k-2025-02-19"`

  - `"mcp-client-2025-04-04"`

  - `"mcp-client-2025-11-20"`

  - `"dev-full-thinking-2025-05-14"`

  - `"interleaved-thinking-2025-05-14"`

  - `"code-execution-2025-05-22"`

  - `"context-1m-2025-08-07"`

  - `"context-management-2025-06-27"`

  - `"model-context-window-exceeded-2025-08-26"`

  - `"fast-mode-2026-02-01"`

  - `"output-300k-2026-03-24"`

  - `"user-profiles-2026-03-24"`

  - `"user-profiles-2026-08-18"`

  - `"user-profiles-2026-09-04"`

  - `"advisor-tool-2026-03-01"`

  - `"managed-agents-2026-04-01"`

  - `"dreaming-2026-04-21"`

  - `"thinking-token-count-2026-05-13"`

  - `"server-side-fallback-2026-06-01"`

  - `"server-side-fallback-2026-07-01"`

  - `"fallback-credit-2026-06-01"`

  - `"fallback-credit-2026-07-01"`

  - `"agent-memory-2026-07-22"`

  - `"mid-conversation-tool-changes-2026-07-01"`

  - `"compact-2026-01-12"`

  - `"computer-use-2025-11-24"`

  - `"mcp-tunnels-2026-06-22"`

  - `"structured-outputs-2025-11-13"`

  - `"task-budgets-2026-03-13"`

  - `"thinking-display-updates-2026-08-18"`

  - `"mid-conversation-output-config-2026-07-01"`

  - `"thinking-binding-controls-2026-08-01"`

  - `"mid-conversation-system-clear-at-2026-08-21"`

  - `"compact-2026-09-04"`

  - `"inline-tools-2026-09-15"`

  - `"mcp-client-2026-09-15"`

  - `"ce-plugins-2026-09-01"`

  - `"spend-limit-reads-2026-09-26"`

  - `"telemetry-destinations-2026-08-11"`

  - `"webhooks-2026-10-07"`

  - `"admin-user-sign-out-2026-10-08"`

  - `"message-threads-2026-08-12"`

  - `"analytics-usage-cost-2026-08-24"`

  - `"experimental-claude-tag-2026-10-21"`

  - `"admin-ip-allowlist-2026-10-22"`

  - `"ce-claude-code-managed-settings-2026-10-06"`

  - `"ce-connectors-2026-09-16"`

  - `"ce-project-tags-2026-10-09"`

  - `"efs-2026-10-01"`

  - `"google-managed-data-controls-2026-09-01"`

  - `"mcp-client-2026-11-21"`

  - `"platform-efs-attestation-2026-11-05"`

  - `"resumption-2026-10-08"`

  - `"thinking-display-titles-2026-12-01"`

  - `"user-profiles-billing-2026-10-01"`

### Body parameters

- `applies_to_all_workspaces: optional boolean or null`

  When true, enables this rule for every workspace in the org (including workspaces created later). Setting `false` is rejected with 400 if no workspace would remain enabled; a rule with only a legacy `workspace_id` binding continues to mint tokens.

- `attributes: optional map[string] or null`

  Replaces the CEL expressions (`{name: expr}` pairs) that extract named values from claims. Send `null` to clear them. Not yet supported; any non-empty value is rejected with 400.

- `description: optional string or null`

  Replaces the description. Omit to leave unchanged; send `null` to clear (the field is stored as an empty string).

  maxLength: 2000

- `match: optional BetaFederationRuleMatch or null`

  Replaces the entire match object. All populated matcher fields must pass.

  - `audience: optional string or null`

    Exact match against the `aud` claim (any element if array). When omitted, the JWT's `aud` must still equal Anthropic's expected audience for the issuer; setting this field overrides that default.

    maxLength: 1024

  - `claims: optional map[string] or null`

    Exact-match `{claim: value}` pairs against top-level claims. Only string-valued claims can be matched; use `condition` for non-string claims.

  - `condition: optional string or null`

    CEL expression over claims for logic the structural fields can't express. Must evaluate to a boolean and may reference only the `claims` variable; a constant-true expression (such as `true`) is rejected with 400.

    maxLength: 4096

  - `subject_prefix: optional string or null`

    Match the verified JWT `sub` claim. Exact match unless the value ends with `*`, in which case it is a prefix match. Example: `repo:my-org/my-repo:ref:refs/heads/main`.

    maxLength: 1024

- `name: optional string or null`

  Replaces the slug identifier (lowercase letters, digits, and hyphens). Must be unique within the organization; a duplicate name returns 409.

  minLength: 1, maxLength: 255

- `oauth_scope: optional string or null`

  Replaces the space-separated OAuth scopes granted on minted tokens. With an OAuth token, you can set `workspace:developer` or `workspace:inference`. To set other scopes, such as `org:admin`, you may need a Console session. See [Permissions and constraints](https://platform.claude.com/docs/en/manage-claude/wif-admin-api?sdk=http#permissions-and-constraints).

  minLength: 1

- `target: optional BetaServiceAccountTarget or null`

  Replaces the entire target object. Currently always a `service_account` target.

  - `type: "service_account"`

  - `service_account_id: string`

    Tagged ID of the service account to mint tokens for.

  - `service_account_name: optional string or null`

    Service account's display name at read time. Ignored on writes.

- `token_lifetime_seconds: optional number or null`

  Replaces the lifetime in seconds for access tokens minted via this rule (60-86400). Minted tokens are capped at `max(60, min(this value, 2 × remaining assertion validity))` seconds.

  minimum: 60, maximum: 86400

- `workspace_id: optional string or null`

  Replaces the existing single workspace enablement (the previous one is removed). Rejected with 400 if the rule is enabled for more than one workspace; use the `/federation_rules/{federation_rule_id}/workspaces` sub-resource instead.
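
The cap described under `token_lifetime_seconds` means a token can be shorter-lived than the configured value. The sketch below evaluates that formula locally; the `minted_lifetime` helper and the sample inputs are hypothetical, and the server's own result is what counts.

```bash
# Hypothetical helper: max(60, min(configured, 2 x remaining)), in seconds.
minted_lifetime() {
  local configured="$1" remaining="$2"
  local cap=$((2 * remaining))

  # min(configured, 2 x remaining assertion validity)
  if [ "$configured" -lt "$cap" ]; then cap="$configured"; fi
  # The cap never drops below 60 seconds.
  if [ "$cap" -lt 60 ]; then cap=60; fi

  echo "$cap"
}

minted_lifetime 3600 7200  # prints 3600: the configured value wins
minted_lifetime 3600 300   # prints 600: limited by the assertion
minted_lifetime 3600 10    # prints 60: the floor applies
```

Raising `token_lifetime_seconds` therefore has no effect once it exceeds twice the remaining validity of the assertion.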

### Returns

- `BetaFederationRule object`

  Authorization rule binding an external OIDC identity to Anthropic.

  Evaluates the match conditions and mints an OAuth access token for the
  resolved target, scoped to a single workspace where the rule is enabled
  (chosen by the caller at exchange time when the rule is enabled for more
  than one). For rules enabled via `workspace_ids` or
  `applies_to_all_workspaces`, the target service account must be a member
  of that workspace (it is implicitly a member of the default workspace);
  rules carrying only the legacy `workspace_id` binding do not enforce
  this membership requirement.

  - `type: "federation_rule"`

    default: federation_rule

  - `id: string`

    Tagged ID of the federation rule.

  - `applies_to_all_workspaces: boolean`

    When true, this rule is enabled for every workspace in the org (including ones created after the rule), and `workspace_ids` is ignored at exchange time.

  - `archived_at: string or null`

    If set, this rule is archived and rejects token exchange.

    format: date-time

  - `archived_by_actor_id: string or null`

    Tagged ID (`user_`/`svac_`) of the actor that archived this rule.

  - `attributes: map[string] or null`

    CEL expressions extracting named values from claims. Not yet supported; always null.

  - `created_at: string`

    When this rule was created.

    format: date-time

  - `created_by_actor_id: string or null`

    Tagged ID (`user_`/`svac_`) of the actor that created this rule.

  - `description: string or null`

    Optional free-text description.

  - `issuer_id: string`

    Tagged ID of the issuer whose tokens this rule accepts.

  - `issuer_name: string or null`

    Issuer's display name at read time.

  - `match: BetaFederationRuleMatch`

    Conditions the verified JWT must satisfy for this rule to apply. All populated matcher fields must pass.

    - `audience: optional string or null`

      Exact match against the `aud` claim (any element if array). When omitted, the JWT's `aud` must still equal Anthropic's expected audience for the issuer; setting this field overrides that default.

      maxLength: 1024

    - `claims: optional map[string] or null`

      Exact-match `{claim: value}` pairs against top-level claims. Only string-valued claims can be matched; use `condition` for non-string claims.

    - `condition: optional string or null`

      CEL expression over claims for logic the structural fields can't express. Must evaluate to a boolean and may reference only the `claims` variable; a constant-true expression (such as `true`) is rejected with 400.

      maxLength: 4096

    - `subject_prefix: optional string or null`

      Match the verified JWT `sub` claim. Exact match unless the value ends with `*`, in which case it is a prefix match. Example: `repo:my-org/my-repo:ref:refs/heads/main`.

      maxLength: 1024

  - `name: string`

    Admin-chosen slug identifier.

  - `oauth_scope: string`

    Space-separated OAuth scopes granted on the minted token.

  - `target: BetaServiceAccountTarget`

    What this rule targets. Check `type` before reading the other fields. Tokens minted via a rule whose target `type` is `service_account` act as that service account.

    - `type: "service_account"`

    - `service_account_id: string`

      Tagged ID of the service account to mint tokens for.

    - `service_account_name: optional string or null`

      Service account's display name at read time. Ignored on writes.

  - `token_lifetime_seconds: number`

    Lifetime in seconds of access tokens minted via this rule. Minted tokens are capped at `max(60, min(this value, 2 × remaining assertion validity))` seconds.

  - `updated_at: string`

    When this rule was last updated.

    format: date-time

  - `updated_by_actor_id: string or null`

    Tagged ID (`user_`/`svac_`) of the actor that last updated this rule.

  - `workspace_id: string or null`

    Legacy single-workspace binding. Prefer `workspace_ids` and the `/federation_rules/{federation_rule_id}/workspaces` sub-resource for managing workspace enablement.

  - `workspace_ids: array of string`

    Tagged IDs of the workspaces this rule is enabled for. May be empty for older rules that only carry the legacy `workspace_id` binding. Ignored at exchange time when `applies_to_all_workspaces` is true (the list may still be non-empty).

### Errors

Any method can also return the general [HTTP errors](https://platform.claude.com/docs/en/api/errors?sdk=http).

Each code below is the value of `error.details.error_code` in the response body.

- `sandbox_egress_restricted` (HTTP status 403)

  The request came from a Claude sandbox with restricted network access, which is not allowed to make this request. Send it from outside the sandbox, or from a sandbox with unrestricted network access.
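
One way to branch on this code from a script is sketched below. The `error_code` helper is hypothetical, and the sample body is an assumption trimmed to the `error.details.error_code` path; real responses may carry more fields.

```bash
# Hypothetical helper: print the error_code value from a JSON body on stdin.
# Assumes the key and its string value appear on the same line.
error_code() {
  sed -n 's/.*"error_code"[[:space:]]*:[[:space:]]*"\([^"]*\)".*/\1/p'
}

# Assumed, abbreviated error body.
body='{"error": {"details": {"error_code": "sandbox_egress_restricted"}}}'

case "$(printf '%s\n' "$body" | error_code)" in
  sandbox_egress_restricted)
    echo 'Send the request from outside the restricted sandbox.' ;;
  *)
    echo 'Fall back to general HTTP error handling.' ;;
esac
```

If `jq` is available, `jq -r '.error.details.error_code // empty'` is a sturdier replacement for the `sed` pattern.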

### Example

```bash
curl https://api.anthropic.com/v1/organizations/federation_rules/$FEDERATION_RULE_ID \
    -H 'Content-Type: application/json' \
    -H 'anthropic-version: 2026-10-21' \
    -H "Authorization: Bearer $ANTHROPIC_API_KEY" \
    -d '{}'
```
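
A partial update with a non-empty body might look like the sketch below, which sets one field, clears another, and omits the rest. The `shorten_lifetime` helper, the `OAUTH_TOKEN` variable, and the 900-second value are hypothetical.

```bash
# Hypothetical helper: set a 15-minute lifetime and clear the description.
# Assumes OAUTH_TOKEN holds an OAuth access token with the org:admin scope.
shorten_lifetime() {
  local rule_id="$1"

  # null clears description; name, match, and target are not sent.
  curl "https://api.anthropic.com/v1/organizations/federation_rules/$rule_id" \
      -H 'Content-Type: application/json' \
      -H 'anthropic-version: 2026-10-21' \
      -H "Authorization: Bearer $OAUTH_TOKEN" \
      -d '{"token_lifetime_seconds": 900, "description": null}'
}
```

Call it as `shorten_lifetime "$FEDERATION_RULE_ID"`. On a shared issuer, this assumes the stored `match` already constrains tenant identity.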

#### Response (200)

```json
{
  "id": "fdrl_01SDCCSbTxrXDpWc1phhtcfK",
  "applies_to_all_workspaces": true,
  "archived_at": "2019-12-27T18:11:19.117Z",
  "archived_by_actor_id": "archived_by_actor_id",
  "attributes": {
    "foo": "string"
  },
  "created_at": "2024-10-30T23:58:27.427722Z",
  "created_by_actor_id": "created_by_actor_id",
  "description": "description",
  "issuer_id": "issuer_id",
  "issuer_name": "issuer_name",
  "match": {
    "audience": "audience",
    "claims": {
      "foo": "string"
    },
    "condition": "condition",
    "subject_prefix": "subject_prefix"
  },
  "name": "prod-deploy-pipeline",
  "oauth_scope": "oauth_scope",
  "target": {
    "service_account_id": "svac_01SDCCSbTxrXDpWc1phhtcfK",
    "type": "service_account",
    "service_account_name": "service_account_name"
  },
  "token_lifetime_seconds": 0,
  "type": "federation_rule",
  "updated_at": "2024-10-30T23:58:27.427722Z",
  "updated_by_actor_id": "updated_by_actor_id",
  "workspace_id": "workspace_id",
  "workspace_ids": [
    "string"
  ]
}
```

## Archive Federation Rule

**POST** `/v1/organizations/federation_rules/{federation_rule_id}/archive`

**Requires an OAuth access token with the `org:admin` scope**, from `ant auth login --scope org:admin` or a workload identity federation rule; Admin API keys are not accepted. See [Manage WIF with the Admin API](https://platform.claude.com/docs/en/manage-claude/wif-admin-api?sdk=http).

Archive a federation rule.

Token exchange through this rule stops immediately, but tokens minted
before archiving remain valid until they expire. Archiving clears the
rule's workspace targeting (`workspace_id` and `workspace_ids` are
emptied). The operation is idempotent; re-archiving returns the rule with
its original `archived_at`.

With an OAuth token, you can manage rules whose `oauth_scope` is
`workspace:developer` or `workspace:inference`. For other scopes, you may
need a Console session. See [Permissions and
constraints](https://platform.claude.com/docs/en/manage-claude/wif-admin-api?sdk=http#permissions-and-constraints).
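
Because archiving does not revoke existing tokens, it can help to estimate when the last one expires. The sketch below archives a rule and prints an upper bound, assuming no outstanding token was minted under a longer `token_lifetime_seconds` than the value you pass in. The `archive_rule` helper and the `OAUTH_TOKEN` variable are hypothetical.

```bash
# Hypothetical helper: archive a rule, then print the Unix time by which
# previously minted tokens should have expired.
# Assumes OAUTH_TOKEN holds an OAuth access token with the org:admin scope.
archive_rule() {
  local rule_id="$1" lifetime="$2"

  # --fail turns an HTTP error into a non-zero exit status.
  curl "https://api.anthropic.com/v1/organizations/federation_rules/$rule_id/archive" \
      --fail --silent --show-error --output /dev/null \
      -X POST \
      -H 'Content-Length: 0' \
      -H 'anthropic-version: 2026-10-21' \
      -H "Authorization: Bearer $OAUTH_TOKEN" || return 1

  # A token minted just before archiving lives at most lifetime seconds.
  echo $(($(date +%s) + lifetime))
}
```

For example, `archive_rule "$FEDERATION_RULE_ID" 3600`. The call is safe to retry, since re-archiving returns the same `archived_at`.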

### Path parameters

- `federation_rule_id: string`

  ID of the federation rule to archive.

### Headers

- `"anthropic-version": optional string`

  The version of the Claude API you want to use.

  Read more about versioning and our version history [here](https://platform.claude.com/docs/en/api/versioning?sdk=http).

- `"anthropic-beta": optional array of AnthropicBeta`

  Optional header to specify the beta version(s) you want to use.

  - `string`

  - `"computer-use-2024-10-22"`

  - `"computer-use-2025-01-24"`

  - `"output-128k-2025-02-19"`

  - `"mcp-client-2025-04-04"`

  - `"mcp-client-2025-11-20"`

  - `"dev-full-thinking-2025-05-14"`

  - `"interleaved-thinking-2025-05-14"`

  - `"code-execution-2025-05-22"`

  - `"context-1m-2025-08-07"`

  - `"context-management-2025-06-27"`

  - `"model-context-window-exceeded-2025-08-26"`

  - `"fast-mode-2026-02-01"`

  - `"output-300k-2026-03-24"`

  - `"user-profiles-2026-03-24"`

  - `"user-profiles-2026-08-18"`

  - `"user-profiles-2026-09-04"`

  - `"advisor-tool-2026-03-01"`

  - `"managed-agents-2026-04-01"`

  - `"dreaming-2026-04-21"`

  - `"thinking-token-count-2026-05-13"`

  - `"server-side-fallback-2026-06-01"`

  - `"server-side-fallback-2026-07-01"`

  - `"fallback-credit-2026-06-01"`

  - `"fallback-credit-2026-07-01"`

  - `"agent-memory-2026-07-22"`

  - `"mid-conversation-tool-changes-2026-07-01"`

  - `"compact-2026-01-12"`

  - `"computer-use-2025-11-24"`

  - `"mcp-tunnels-2026-06-22"`

  - `"structured-outputs-2025-11-13"`

  - `"task-budgets-2026-03-13"`

  - `"thinking-display-updates-2026-08-18"`

  - `"mid-conversation-output-config-2026-07-01"`

  - `"thinking-binding-controls-2026-08-01"`

  - `"mid-conversation-system-clear-at-2026-08-21"`

  - `"compact-2026-09-04"`

  - `"inline-tools-2026-09-15"`

  - `"mcp-client-2026-09-15"`

  - `"ce-plugins-2026-09-01"`

  - `"spend-limit-reads-2026-09-26"`

  - `"telemetry-destinations-2026-08-11"`

  - `"webhooks-2026-10-07"`

  - `"admin-user-sign-out-2026-10-08"`

  - `"message-threads-2026-08-12"`

  - `"analytics-usage-cost-2026-08-24"`

  - `"experimental-claude-tag-2026-10-21"`

  - `"admin-ip-allowlist-2026-10-22"`

  - `"ce-claude-code-managed-settings-2026-10-06"`

  - `"ce-connectors-2026-09-16"`

  - `"ce-project-tags-2026-10-09"`

  - `"efs-2026-10-01"`

  - `"google-managed-data-controls-2026-09-01"`

  - `"mcp-client-2026-11-21"`

  - `"platform-efs-attestation-2026-11-05"`

  - `"resumption-2026-10-08"`

  - `"thinking-display-titles-2026-12-01"`

  - `"user-profiles-billing-2026-10-01"`

### Returns

- `BetaFederationRule object`

  Authorization rule binding an external OIDC identity to Anthropic.

  Evaluates the match conditions and mints an OAuth access token for the
  resolved target, scoped to a single workspace where the rule is enabled
  (chosen by the caller at exchange time when the rule is enabled for more
  than one). For rules enabled via `workspace_ids` or
  `applies_to_all_workspaces`, the target service account must be a member
  of that workspace (it is implicitly a member of the default workspace);
  rules carrying only the legacy `workspace_id` binding do not enforce
  this membership requirement.

  - `type: "federation_rule"`

    default: federation_rule

  - `id: string`

    Tagged ID of the federation rule.

  - `applies_to_all_workspaces: boolean`

    When true, this rule is enabled for every workspace in the org (including ones created after the rule), and `workspace_ids` is ignored at exchange time.

  - `archived_at: string or null`

    If set, this rule is archived and rejects token exchange.

    format: date-time

  - `archived_by_actor_id: string or null`

    Tagged ID (`user_`/`svac_`) of the actor that archived this rule.

  - `attributes: map[string] or null`

    CEL expressions extracting named values from claims. Not yet supported; always null.

  - `created_at: string`

    When this rule was created.

    format: date-time

  - `created_by_actor_id: string or null`

    Tagged ID (`user_`/`svac_`) of the actor that created this rule.

  - `description: string or null`

    Optional free-text description.

  - `issuer_id: string`

    Tagged ID of the issuer whose tokens this rule accepts.

  - `issuer_name: string or null`

    Issuer's display name at read time.

  - `match: BetaFederationRuleMatch`

    Conditions the verified JWT must satisfy for this rule to apply. All populated matcher fields must pass.

    - `audience: optional string or null`

      Exact match against the `aud` claim (any element if array). When omitted, the JWT's `aud` must still equal Anthropic's expected audience for the issuer; setting this field overrides that default.

      maxLength: 1024

    - `claims: optional map[string] or null`

      Exact-match `{claim: value}` pairs against top-level claims. Only string-valued claims can be matched; use `condition` for non-string claims.

    - `condition: optional string or null`

      CEL expression over claims for logic the structural fields can't express. Must evaluate to a boolean and may reference only the `claims` variable; a constant-true expression (such as `true`) is rejected with 400.

      maxLength: 4096

    - `subject_prefix: optional string or null`

      Match the verified JWT `sub` claim. Exact match unless the value ends with `*`, in which case it is a prefix match. Example: `repo:my-org/my-repo:ref:refs/heads/main`.

      maxLength: 1024

  - `name: string`

    Admin-chosen slug identifier.

  - `oauth_scope: string`

    Space-separated OAuth scopes granted on the minted token.

  - `target: BetaServiceAccountTarget`

    What this rule targets. Check `type` before reading the other fields. Tokens minted via a rule whose target `type` is `service_account` act as that service account.

    - `type: "service_account"`

    - `service_account_id: string`

      Tagged ID of the service account to mint tokens for.

    - `service_account_name: optional string or null`

      Service account's display name at read time. Ignored on writes.

  - `token_lifetime_seconds: number`

    Lifetime in seconds of access tokens minted via this rule. Minted tokens are capped at `max(60, min(this value, 2 × remaining assertion validity))` seconds.

  - `updated_at: string`

    When this rule was last updated.

    format: date-time

  - `updated_by_actor_id: string or null`

    Tagged ID (`user_`/`svac_`) of the actor that last updated this rule.

  - `workspace_id: string or null`

    Legacy single-workspace binding. Prefer `workspace_ids` and the `/federation_rules/{federation_rule_id}/workspaces` sub-resource for managing workspace enablement.

  - `workspace_ids: array of string`

    Tagged IDs of the workspaces this rule is enabled for. May be empty for older rules that only carry the legacy `workspace_id` binding. Ignored at exchange time when `applies_to_all_workspaces` is true (the list may still be non-empty).

### Errors

Any method can also return the general [HTTP errors](https://platform.claude.com/docs/en/api/errors?sdk=http).

Each code below is the value of `error.details.error_code` in the response body.

- `sandbox_egress_restricted` (HTTP status 403)

  The request came from a Claude sandbox with restricted network access, which is not allowed to make this request. Send it from outside the sandbox, or from a sandbox with unrestricted network access.

### Example

```bash
curl https://api.anthropic.com/v1/organizations/federation_rules/$FEDERATION_RULE_ID/archive \
    -X POST \
    -H 'Content-Length: 0' \
    -H 'anthropic-version: 2026-10-21' \
    -H "Authorization: Bearer $ANTHROPIC_API_KEY"
```

#### Response (200)

```json
{
  "id": "fdrl_01SDCCSbTxrXDpWc1phhtcfK",
  "applies_to_all_workspaces": true,
  "archived_at": "2019-12-27T18:11:19.117Z",
  "archived_by_actor_id": "archived_by_actor_id",
  "attributes": {
    "foo": "string"
  },
  "created_at": "2024-10-30T23:58:27.427722Z",
  "created_by_actor_id": "created_by_actor_id",
  "description": "description",
  "issuer_id": "issuer_id",
  "issuer_name": "issuer_name",
  "match": {
    "audience": "audience",
    "claims": {
      "foo": "string"
    },
    "condition": "condition",
    "subject_prefix": "subject_prefix"
  },
  "name": "prod-deploy-pipeline",
  "oauth_scope": "oauth_scope",
  "target": {
    "service_account_id": "svac_01SDCCSbTxrXDpWc1phhtcfK",
    "type": "service_account",
    "service_account_name": "service_account_name"
  },
  "token_lifetime_seconds": 0,
  "type": "federation_rule",
  "updated_at": "2024-10-30T23:58:27.427722Z",
  "updated_by_actor_id": "updated_by_actor_id",
  "workspace_id": "workspace_id",
  "workspace_ids": [
    "string"
  ]
}
```

## Domain types

### Beta Federation Rule

- `BetaFederationRule object`

  Authorization rule binding an external OIDC identity to Anthropic.

  Evaluates the match conditions and mints an OAuth access token for the
  resolved target, scoped to a single workspace where the rule is enabled
  (chosen by the caller at exchange time when the rule is enabled for more
  than one). For rules enabled via `workspace_ids` or
  `applies_to_all_workspaces`, the target service account must be a member
  of that workspace (it is implicitly a member of the default workspace);
  rules carrying only the legacy `workspace_id` binding do not enforce
  this membership requirement.

  - `type: "federation_rule"`

    default: federation_rule

  - `id: string`

    Tagged ID of the federation rule.

  - `applies_to_all_workspaces: boolean`

    When true, this rule is enabled for every workspace in the org (including ones created after the rule), and `workspace_ids` is ignored at exchange time.

  - `archived_at: string or null`

    If set, this rule is archived and rejects token exchange.

    format: date-time

  - `archived_by_actor_id: string or null`

    Tagged ID (`user_`/`svac_`) of the actor that archived this rule.

  - `attributes: map[string] or null`

    CEL expressions extracting named values from claims. Not yet supported; always null.

  - `created_at: string`

    When this rule was created.

    format: date-time

  - `created_by_actor_id: string or null`

    Tagged ID (`user_`/`svac_`) of the actor that created this rule.

  - `description: string or null`

    Optional free-text description.

  - `issuer_id: string`

    Tagged ID of the issuer whose tokens this rule accepts.

  - `issuer_name: string or null`

    Issuer's display name at read time.

  - `match: BetaFederationRuleMatch`

    Conditions the verified JWT must satisfy for this rule to apply. All populated matcher fields must pass.

    - `audience: optional string or null`

      Exact match against the `aud` claim (any element if array). When omitted, the JWT's `aud` must still equal Anthropic's expected audience for the issuer; setting this field overrides that default.

      maxLength: 1024

    - `claims: optional map[string] or null`

      Exact-match `{claim: value}` pairs against top-level claims. Only string-valued claims can be matched; use `condition` for non-string claims.

    - `condition: optional string or null`

      CEL expression over claims for logic the structural fields can't express. Must evaluate to a boolean and may reference only the `claims` variable; a constant-true expression (such as `true`) is rejected with 400.

      maxLength: 4096

    - `subject_prefix: optional string or null`

      Match the verified JWT `sub` claim. Exact match unless the value ends with `*`, in which case it is a prefix match. Example: `repo:my-org/my-repo:ref:refs/heads/main`.

      maxLength: 1024

  - `name: string`

    Admin-chosen slug identifier.

  - `oauth_scope: string`

    Space-separated OAuth scopes granted on the minted token.

  - `target: BetaServiceAccountTarget`

    What this rule targets. Check `type` before reading the other fields. Tokens minted via a rule whose target `type` is `service_account` act as that service account.

    - `type: "service_account"`

    - `service_account_id: string`

      Tagged ID of the service account to mint tokens for.

    - `service_account_name: optional string or null`

      Service account's display name at read time. Ignored on writes.

  - `token_lifetime_seconds: number`

    Lifetime in seconds of access tokens minted via this rule. Minted tokens are capped at `max(60, min(this value, 2 × remaining assertion validity))` seconds.

  - `updated_at: string`

    When this rule was last updated.

    format: date-time

  - `updated_by_actor_id: string or null`

    Tagged ID (`user_`/`svac_`) of the actor that last updated this rule.

  - `workspace_id: string or null`

    Legacy single-workspace binding. Prefer `workspace_ids` and the `/federation_rules/{federation_rule_id}/workspaces` sub-resource for managing workspace enablement.

  - `workspace_ids: array of string`

    Tagged IDs of the workspaces this rule is enabled for. May be empty for older rules that only carry the legacy `workspace_id` binding. Ignored at exchange time when `applies_to_all_workspaces` is true (the list may still be non-empty).
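
Several of these fields interact when a caller requests a workspace at exchange time. The sketch below is one reading of their descriptions, not the server's implementation; the `workspace_check` helper, its result labels, the order of the checks, and the `ws-a` style IDs are all assumptions.

```bash
# Hypothetical helper. Arguments (pass "" for null):
#   requested archived_at applies_to_all_workspaces workspace_id [workspace_ids...]
workspace_check() {
  local requested="$1" archived_at="$2" all="$3" legacy="$4" id
  shift 4

  # An archived rule rejects token exchange.
  if [ -n "$archived_at" ]; then echo rejected; return 0; fi

  # applies_to_all_workspaces makes workspace_ids irrelevant.
  if [ "$all" = true ]; then echo membership-required; return 0; fi

  for id in "$@"; do
    if [ "$id" = "$requested" ]; then echo membership-required; return 0; fi
  done

  # A rule with only the legacy binding does not enforce membership.
  if [ "$#" -eq 0 ] && [ -n "$legacy" ] && [ "$legacy" = "$requested" ]; then
    echo allowed
    return 0
  fi

  echo rejected
}

workspace_check ws-b "" true "" ws-a   # prints membership-required
workspace_check ws-b "" false "" ws-a  # prints rejected
workspace_check ws-a "" false ws-a     # prints allowed
```

Here `membership-required` means the exchange also needs the target service account to be a member of the requested workspace.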

### Beta Federation Rule Match

- `BetaFederationRuleMatch object`

  Conditions an incoming JWT must satisfy for the rule to apply.

  All populated fields must pass. Omitted fields are skipped, except that
  `aud` is still checked against the default audience when `audience` is
  omitted. At least one of `subject_prefix` (other than a wildcard-only
  value like `*`), `claims`, or `condition` is required. `audience` alone
  is not sufficient, and neither is an `iss` entry in `claims` that equals
  the issuer's own `issuer_url`, because it narrows nothing.

  - `audience: optional string or null`

    Exact match against the `aud` claim (any element if array). When omitted, the JWT's `aud` must still equal Anthropic's expected audience for the issuer; setting this field overrides that default.

    maxLength: 1024

  - `claims: optional map[string] or null`

    Exact-match `{claim: value}` pairs against top-level claims. Only string-valued claims can be matched; use `condition` for non-string claims.

  - `condition: optional string or null`

    CEL expression over claims for logic the structural fields can't express. Must evaluate to a boolean and may reference only the `claims` variable; a constant-true expression (such as `true`) is rejected with 400.

    maxLength: 4096

  - `subject_prefix: optional string or null`

    Match the verified JWT `sub` claim. Exact match unless the value ends with `*`, in which case it is a prefix match. Example: `repo:my-org/my-repo:ref:refs/heads/main`.

    maxLength: 1024
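
Despite its name, `subject_prefix` is only a prefix match when the value ends with `*`. The sketch below mirrors that description so you can try a value against a sample `sub`; the `subject_matches` helper and the sample subjects are hypothetical, and it assumes a `*` elsewhere in the value is literal.

```bash
# Hypothetical helper: succeed if the sub claim matches the subject_prefix value.
subject_matches() {
  local value="$1" sub="$2" prefix

  case "$value" in
    *'*')
      # Trailing *: drop it and compare the rest as a literal prefix.
      prefix="${value%?}"
      case "$sub" in "$prefix"*) return 0 ;; esac
      ;;
    "$sub")
      # No trailing *: only an identical string matches.
      return 0
      ;;
  esac
  return 1
}

sub='repo:my-org/my-repo:ref:refs/heads/main'
for value in 'repo:my-org/*' 'repo:my-org/' 'repo:my-org*'; do
  if subject_matches "$value" "$sub"; then
    echo "match: $value"
  else
    echo "no match: $value"
  fi
done
```

The first and third values match and the second does not. Keeping the `/` before the `*` matters: `repo:my-org*` would also match a subject that starts with `repo:my-org-other/`.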

### Beta Federation Rule Workspace

- `BetaFederationRuleWorkspace object`

  - `type: "federation_rule_workspace"`

    default: federation_rule_workspace

  - `created_at: string`

    When this workspace was enabled for the rule.

    format: date-time

  - `created_by_actor_id: string or null`

    Tagged ID (`user_...` or `svac_...`) of the actor that enabled this workspace for the rule, if known.

  - `federation_rule_id: string`

    Tagged ID of the federation rule.

  - `workspace_id: string`

    Tagged ID of the workspace this rule is enabled for.

  - `workspace_name: string or null`

    Workspace display name. Populated when listing; null in the enable response.

### Beta Service Account Target

- `BetaServiceAccountTarget object`

  Bind to a fixed service account by ID.

  - `type: "service_account"`

  - `service_account_id: string`

    Tagged ID of the service account to mint tokens for.

  - `service_account_name: optional string or null`

    Service account's display name at read time. Ignored on writes.
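
On writes, a target only needs `type` and `service_account_id`. As a sketch, the function below points an existing rule at a different service account through the update endpoint; the `retarget_rule` helper and the `OAUTH_TOKEN` variable are hypothetical.

```bash
# Hypothetical helper: replace a rule's target object.
# Assumes OAUTH_TOKEN holds an OAuth access token with the org:admin scope.
retarget_rule() {
  local rule_id="$1" service_account_id="$2"

  # service_account_name is ignored on writes, so it is left out.
  curl "https://api.anthropic.com/v1/organizations/federation_rules/$rule_id" \
      -H 'Content-Type: application/json' \
      -H 'anthropic-version: 2026-10-21' \
      -H "Authorization: Bearer $OAUTH_TOKEN" \
      -d "{
        \"target\": {
          \"type\": \"service_account\",
          \"service_account_id\": \"$service_account_id\"
        }
      }"
}
```

For example, `retarget_rule "$FEDERATION_RULE_ID" svac_01SDCCSbTxrXDpWc1phhtcfK`. The service account must already exist in your organization.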

## Rules › Workspaces

### Add Federation Rule Workspace

**POST** `/v1/organizations/federation_rules/{federation_rule_id}/workspaces`

**Requires an OAuth access token with the `org:admin` scope**, from `ant auth login --scope org:admin` or a workload identity federation rule; Admin API keys are not accepted. See [Manage WIF with the Admin API](https://platform.claude.com/docs/en/manage-claude/wif-admin-api?sdk=http).

Enable a federation rule for a workspace.

The operation is idempotent; re-enabling returns the existing enablement.
The rule and workspace must both belong to your organization, and archived
rules are rejected with 400. Membership of the rule's target service
account in this workspace is not checked at enablement. Instead, token
exchange into this workspace is rejected unless the target is a member (it
is implicitly a member of the default workspace).

With an OAuth token, you can manage rules whose `oauth_scope` is
`workspace:developer` or `workspace:inference`. For other scopes, you may
need a Console session. See [Permissions and
constraints](https://platform.claude.com/docs/en/manage-claude/wif-admin-api?sdk=http#permissions-and-constraints).
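
Each call enables one workspace, so enabling several takes one request apiece. A minimal sketch follows; the `enable_workspaces` helper and the `OAUTH_TOKEN` variable are hypothetical.

```bash
# Hypothetical helper: enable a rule for each workspace ID passed after the rule ID.
# Assumes OAUTH_TOKEN holds an OAuth access token with the org:admin scope.
enable_workspaces() {
  local rule_id="$1" workspace_id
  shift

  for workspace_id in "$@"; do
    # Stop at the first HTTP error, such as a 400 for an archived rule.
    curl "https://api.anthropic.com/v1/organizations/federation_rules/$rule_id/workspaces" \
        --fail --silent --show-error \
        -H 'Content-Type: application/json' \
        -H 'anthropic-version: 2026-10-21' \
        -H "Authorization: Bearer $OAUTH_TOKEN" \
        -d "{\"workspace_id\": \"$workspace_id\"}" || return 1
    echo  # separate consecutive responses with a newline
  done
}
```

After a partial failure, you can rerun the function with the full list, since workspaces that are already enabled return their existing enablement.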

#### Path parameters

- `federation_rule_id: string`

  ID of the federation rule.

#### Headers

- `"anthropic-version": optional string`

  The version of the Claude API you want to use.

  Read more about versioning and our version history [here](https://platform.claude.com/docs/en/api/versioning?sdk=http).

- `"anthropic-beta": optional array of AnthropicBeta`

  Optional header to specify the beta version(s) you want to use.

  - `string`

  - `"computer-use-2024-10-22"`

  - `"computer-use-2025-01-24"`

  - `"output-128k-2025-02-19"`

  - `"mcp-client-2025-04-04"`

  - `"mcp-client-2025-11-20"`

  - `"dev-full-thinking-2025-05-14"`

  - `"interleaved-thinking-2025-05-14"`

  - `"code-execution-2025-05-22"`

  - `"context-1m-2025-08-07"`

  - `"context-management-2025-06-27"`

  - `"model-context-window-exceeded-2025-08-26"`

  - `"fast-mode-2026-02-01"`

  - `"output-300k-2026-03-24"`

  - `"user-profiles-2026-03-24"`

  - `"user-profiles-2026-08-18"`

  - `"user-profiles-2026-09-04"`

  - `"advisor-tool-2026-03-01"`

  - `"managed-agents-2026-04-01"`

  - `"dreaming-2026-04-21"`

  - `"thinking-token-count-2026-05-13"`

  - `"server-side-fallback-2026-06-01"`

  - `"server-side-fallback-2026-07-01"`

  - `"fallback-credit-2026-06-01"`

  - `"fallback-credit-2026-07-01"`

  - `"agent-memory-2026-07-22"`

  - `"mid-conversation-tool-changes-2026-07-01"`

  - `"compact-2026-01-12"`

  - `"computer-use-2025-11-24"`

  - `"mcp-tunnels-2026-06-22"`

  - `"structured-outputs-2025-11-13"`

  - `"task-budgets-2026-03-13"`

  - `"thinking-display-updates-2026-08-18"`

  - `"mid-conversation-output-config-2026-07-01"`

  - `"thinking-binding-controls-2026-08-01"`

  - `"mid-conversation-system-clear-at-2026-08-21"`

  - `"compact-2026-09-04"`

  - `"inline-tools-2026-09-15"`

  - `"mcp-client-2026-09-15"`

  - `"ce-plugins-2026-09-01"`

  - `"spend-limit-reads-2026-09-26"`

  - `"telemetry-destinations-2026-08-11"`

  - `"webhooks-2026-10-07"`

  - `"admin-user-sign-out-2026-10-08"`

  - `"message-threads-2026-08-12"`

  - `"analytics-usage-cost-2026-08-24"`

  - `"experimental-claude-tag-2026-10-21"`

  - `"admin-ip-allowlist-2026-10-22"`

  - `"ce-claude-code-managed-settings-2026-10-06"`

  - `"ce-connectors-2026-09-16"`

  - `"ce-project-tags-2026-10-09"`

  - `"efs-2026-10-01"`

  - `"google-managed-data-controls-2026-09-01"`

  - `"mcp-client-2026-11-21"`

  - `"platform-efs-attestation-2026-11-05"`

  - `"resumption-2026-10-08"`

  - `"thinking-display-titles-2026-12-01"`

  - `"user-profiles-billing-2026-10-01"`

#### Body parameters

- `workspace_id: string`

  Tagged ID of the workspace to enable this rule for.

#### Returns

- `BetaFederationRuleWorkspace object`

  - `type: "federation_rule_workspace"`

    default: federation_rule_workspace

  - `created_at: string`

    When this workspace was enabled for the rule.

    format: date-time

  - `created_by_actor_id: string or null`

    Tagged ID (`user_...` or `svac_...`) of the actor that enabled this workspace for the rule, if known.

  - `federation_rule_id: string`

    Tagged ID of the federation rule.

  - `workspace_id: string`

    Tagged ID of the workspace this rule is enabled for.

  - `workspace_name: string or null`

    Workspace display name. Populated when listing; null in the enable response.

#### Errors

Any method can also return the general [HTTP errors](https://platform.claude.com/docs/en/api/errors?sdk=http).

Each code below is the value of `error.details.error_code` in the response body.

- `sandbox_egress_restricted` (HTTP status 403)

  The request came from a Claude sandbox with restricted network access, and such sandboxes are not allowed to make this request. Send it from outside the sandbox, or from a sandbox with unrestricted network access.
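
A client can separate this error from other failures by looking at both the HTTP status and the error code. This is a minimal sketch: the function name and its output labels are hypothetical, the sample body is abbreviated to the `error.details.error_code` path, and a text match stands in for real JSON parsing.

```bash
# Hypothetical helper: map an HTTP status and response body to a label.
classify_response() {
  local status="$1" body="$2"
  local pattern='"error_code"[[:space:]]*:[[:space:]]*"sandbox_egress_restricted"'

  if [ "$status" = "200" ]; then
    echo "ok"
  elif [ "$status" = "403" ] && printf '%s' "$body" | grep -Eq "$pattern"; then
    # The request has to be sent from a different environment.
    echo "send-from-outside-sandbox"
  else
    echo "other-error"
  fi
}

# Assumed, abbreviated error body.
classify_response 403 '{"error": {"details": {"error_code": "sandbox_egress_restricted"}}}'
# prints "send-from-outside-sandbox"
```

With `curl`, `-o FILE -w '%{http_code}'` writes the body to a file and prints the status, which supplies both arguments.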

#### Example

```bash
curl https://api.anthropic.com/v1/organizations/federation_rules/$FEDERATION_RULE_ID/workspaces \
    -H 'Content-Type: application/json' \
    -H 'anthropic-version: 2026-10-21' \
    -H "Authorization: Bearer $ANTHROPIC_API_KEY" \
    -d '{
          "workspace_id": "wrkspc_01AbCdEfGhJkLmNpQrStUvWx"
        }'
```

##### Response (200)

```json
{
  "created_at": "2024-10-30T23:58:27.427722Z",
  "created_by_actor_id": "created_by_actor_id",
  "federation_rule_id": "federation_rule_id",
  "type": "federation_rule_workspace",
  "workspace_id": "workspace_id",
  "workspace_name": "workspace_name"
}
```
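
Each request enables a single workspace, so covering several workspaces takes one call per workspace. The sketch below loops over the IDs and relies on idempotency to make retries safe. The function name is hypothetical, and `ACCESS_TOKEN` is an assumed variable name for an OAuth access token with the `org:admin` scope.

```bash
# Hypothetical helper. Assumes ACCESS_TOKEN holds an org:admin OAuth token.
# Usage: enable_rule_for_workspaces RULE_ID WORKSPACE_ID...
enable_rule_for_workspaces() {
  local rule_id="$1" workspace_id
  shift

  for workspace_id in "$@"; do
    # --retry repeats the request on transient errors, which is safe because
    # re-enabling returns the existing enablement. --fail turns HTTP errors
    # into a nonzero exit status, which stops the loop.
    curl --fail --silent --show-error --retry 3 \
        "https://api.anthropic.com/v1/organizations/federation_rules/$rule_id/workspaces" \
        -H 'Content-Type: application/json' \
        -H 'anthropic-version: 2026-10-21' \
        -H "Authorization: Bearer $ACCESS_TOKEN" \
        -d "{\"workspace_id\": \"$workspace_id\"}" || return 1
    echo  # separate consecutive response bodies
  done
}
```

If the loop stops partway, you can run it again with the same arguments: workspaces that are already enabled return their existing enablement.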

### List Federation Rule Workspaces

**GET** `/v1/organizations/federation_rules/{federation_rule_id}/workspaces`

**Requires an OAuth access token with the `org:admin` scope**, from `ant auth login --scope org:admin` or a workload identity federation rule; Admin API keys are not accepted. See [Manage WIF with the Admin API](https://platform.claude.com/docs/en/manage-claude/wif-admin-api?sdk=http).

List workspaces where this federation rule is enabled.

Returns all workspace enablements in a single response; the `limit` and
`page` parameters are accepted but have no effect, and `next_page` is
always `null`. The response includes only explicit per-workspace
enablements. For rules that use `applies_to_all_workspaces` or a legacy
single `workspace_id`, check those fields on the rule itself.
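
Since this list is not the whole picture, deciding whether a rule applies to a workspace means combining it with the two fields on the rule. A minimal sketch, assuming `applies_to_all_workspaces` is a boolean and that any one of the three sources is sufficient. The function name and IDs are hypothetical, and a text match stands in for real JSON parsing.

```bash
# Hypothetical helper. Assumes any one of the three sources is sufficient.
# Usage: rule_covers_workspace TARGET APPLIES_TO_ALL LEGACY_WORKSPACE_ID LIST_JSON
rule_covers_workspace() {
  local target="$1" applies_to_all="$2" legacy_id="$3" list_json="$4"

  # Fields read from the rule itself (pass "" when there is no legacy ID).
  [ "$applies_to_all" = "true" ] && return 0
  [ "$legacy_id" = "$target" ] && return 0

  # Explicit enablements returned by this endpoint.
  printf '%s' "$list_json" |
    grep -Eq "\"workspace_id\"[[:space:]]*:[[:space:]]*\"$target\""
}

# An empty list does not mean the rule is disabled everywhere.
rule_covers_workspace wrkspc_a true "" '{"data": [], "next_page": null}' && echo "covered"
# prints "covered"
```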

#### Path parameters

- `federation_rule_id: string`

  ID of the federation rule.

#### Query parameters

- `limit: optional number`

  Number of results per page. Accepted but has no effect on this endpoint.

  default: 20, minimum: 1, maximum: 100

- `page: optional string`

  Opaque cursor from a previous response's `next_page`. Accepted but has no effect on this endpoint.

#### Headers

- `"anthropic-version": optional string`

  The version of the Claude API you want to use.

  Read more about [versioning and our version history](https://platform.claude.com/docs/en/api/versioning?sdk=http).

- `"anthropic-beta": optional array of AnthropicBeta`

  Optional header to specify the beta version(s) you want to use.

  - `string`

  - `"computer-use-2024-10-22"`

  - `"computer-use-2025-01-24"`

  - `"output-128k-2025-02-19"`

  - `"mcp-client-2025-04-04"`

  - `"mcp-client-2025-11-20"`

  - `"dev-full-thinking-2025-05-14"`

  - `"interleaved-thinking-2025-05-14"`

  - `"code-execution-2025-05-22"`

  - `"context-1m-2025-08-07"`

  - `"context-management-2025-06-27"`

  - `"model-context-window-exceeded-2025-08-26"`

  - `"fast-mode-2026-02-01"`

  - `"output-300k-2026-03-24"`

  - `"user-profiles-2026-03-24"`

  - `"user-profiles-2026-08-18"`

  - `"user-profiles-2026-09-04"`

  - `"advisor-tool-2026-03-01"`

  - `"managed-agents-2026-04-01"`

  - `"dreaming-2026-04-21"`

  - `"thinking-token-count-2026-05-13"`

  - `"server-side-fallback-2026-06-01"`

  - `"server-side-fallback-2026-07-01"`

  - `"fallback-credit-2026-06-01"`

  - `"fallback-credit-2026-07-01"`

  - `"agent-memory-2026-07-22"`

  - `"mid-conversation-tool-changes-2026-07-01"`

  - `"compact-2026-01-12"`

  - `"computer-use-2025-11-24"`

  - `"mcp-tunnels-2026-06-22"`

  - `"structured-outputs-2025-11-13"`

  - `"task-budgets-2026-03-13"`

  - `"thinking-display-updates-2026-08-18"`

  - `"mid-conversation-output-config-2026-07-01"`

  - `"thinking-binding-controls-2026-08-01"`

  - `"mid-conversation-system-clear-at-2026-08-21"`

  - `"compact-2026-09-04"`

  - `"inline-tools-2026-09-15"`

  - `"mcp-client-2026-09-15"`

  - `"ce-plugins-2026-09-01"`

  - `"spend-limit-reads-2026-09-26"`

  - `"telemetry-destinations-2026-08-11"`

  - `"webhooks-2026-10-07"`

  - `"admin-user-sign-out-2026-10-08"`

  - `"message-threads-2026-08-12"`

  - `"analytics-usage-cost-2026-08-24"`

  - `"experimental-claude-tag-2026-10-21"`

  - `"admin-ip-allowlist-2026-10-22"`

  - `"ce-claude-code-managed-settings-2026-10-06"`

  - `"ce-connectors-2026-09-16"`

  - `"ce-project-tags-2026-10-09"`

  - `"efs-2026-10-01"`

  - `"google-managed-data-controls-2026-09-01"`

  - `"mcp-client-2026-11-21"`

  - `"platform-efs-attestation-2026-11-05"`

  - `"resumption-2026-10-08"`

  - `"thinking-display-titles-2026-12-01"`

  - `"user-profiles-billing-2026-10-01"`

#### Returns

- `data: array of BetaFederationRuleWorkspace`

  - `type: "federation_rule_workspace"`

    default: federation_rule_workspace

  - `created_at: string`

    When this workspace was enabled for the rule.

    format: date-time

  - `created_by_actor_id: string or null`

    Tagged ID (`user_...` or `svac_...`) of the actor that enabled this workspace for the rule, if known.

  - `federation_rule_id: string`

    Tagged ID of the federation rule.

  - `workspace_id: string`

    Tagged ID of the workspace this rule is enabled for.

  - `workspace_name: string or null`

    Workspace display name. Populated when listing; null in the enable response.

- `next_page: string or null`

  Opaque cursor for the next page; null when there are no more results. Always null for this endpoint, which returns all results in a single response.

#### Example

```bash
curl https://api.anthropic.com/v1/organizations/federation_rules/$FEDERATION_RULE_ID/workspaces \
    -H 'anthropic-version: 2026-10-21' \
    -H "Authorization: Bearer $ANTHROPIC_API_KEY"
```

##### Response (200)

```json
{
  "data": [
    {
      "created_at": "2024-10-30T23:58:27.427722Z",
      "created_by_actor_id": "created_by_actor_id",
      "federation_rule_id": "federation_rule_id",
      "type": "federation_rule_workspace",
      "workspace_id": "workspace_id",
      "workspace_name": "workspace_name"
    }
  ],
  "next_page": "next_page"
}
```
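
Because the whole list arrives in one response, collecting the enabled workspace IDs needs a single request and no pagination loop. This is one possible sketch: the function names are hypothetical, `ACCESS_TOKEN` is an assumed variable name for an `org:admin` OAuth token, and text matching stands in for a JSON parser.

```bash
# Hypothetical helper: read a list response on stdin, print one ID per line.
extract_workspace_ids() {
  # "|| true" keeps an empty "data" array from counting as a failure.
  { grep -o '"workspace_id"[[:space:]]*:[[:space:]]*"[^"]*"' || true; } |
    sed 's/.*"\([^"]*\)"$/\1/'
}

# Hypothetical helper. Assumes ACCESS_TOKEN holds an org:admin OAuth token.
list_enabled_workspace_ids() {
  local rule_id="$1" body
  # Capture the body first so that a failed request is reported to the caller.
  body="$(curl --fail --silent --show-error \
      "https://api.anthropic.com/v1/organizations/federation_rules/$rule_id/workspaces" \
      -H 'anthropic-version: 2026-10-21' \
      -H "Authorization: Bearer $ACCESS_TOKEN")" || return 1
  printf '%s\n' "$body" | extract_workspace_ids
}
```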

### Remove Federation Rule Workspace

**DELETE** `/v1/organizations/federation_rules/{federation_rule_id}/workspaces/{workspace_id}`

**Requires an OAuth access token with the `org:admin` scope**, from `ant auth login --scope org:admin` or a workload identity federation rule; Admin API keys are not accepted. See [Manage WIF with the Admin API](https://platform.claude.com/docs/en/manage-claude/wif-admin-api?sdk=http).

Disable a federation rule for a workspace.

This operation is idempotent: it succeeds even if the enablement was already
removed. With an OAuth token, you can manage rules whose `oauth_scope` is
`workspace:developer` or `workspace:inference`. For other scopes, you may
need a Console session. See [Permissions and
constraints](https://platform.claude.com/docs/en/manage-claude/wif-admin-api?sdk=http#permissions-and-constraints).
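
A script can apply the scope constraint before sending a request, so that rules which may need a Console session are flagged instead of failing mid-run. A minimal sketch, assuming you have already read the rule's `oauth_scope`; the function name and its output labels are hypothetical.

```bash
# Hypothetical helper: suggest how to manage a rule, given its oauth_scope.
management_path_for_scope() {
  case "$1" in
    workspace:developer | workspace:inference)
      echo "oauth-token"
      ;;
    *)
      # Other scopes may need a Console session; this is a hint, not a verdict.
      echo "console-may-be-required"
      ;;
  esac
}

management_path_for_scope workspace:inference  # prints "oauth-token"
```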

#### Path parameters

- `federation_rule_id: string`

  ID of the federation rule.

- `workspace_id: string`

  ID of the workspace to disable this rule for.

#### Headers

- `"anthropic-version": optional string`

  The version of the Claude API you want to use.

  Read more about [versioning and our version history](https://platform.claude.com/docs/en/api/versioning?sdk=http).

- `"anthropic-beta": optional array of AnthropicBeta`

  Optional header to specify the beta version(s) you want to use.

  - `string`

  - `"computer-use-2024-10-22"`

  - `"computer-use-2025-01-24"`

  - `"output-128k-2025-02-19"`

  - `"mcp-client-2025-04-04"`

  - `"mcp-client-2025-11-20"`

  - `"dev-full-thinking-2025-05-14"`

  - `"interleaved-thinking-2025-05-14"`

  - `"code-execution-2025-05-22"`

  - `"context-1m-2025-08-07"`

  - `"context-management-2025-06-27"`

  - `"model-context-window-exceeded-2025-08-26"`

  - `"fast-mode-2026-02-01"`

  - `"output-300k-2026-03-24"`

  - `"user-profiles-2026-03-24"`

  - `"user-profiles-2026-08-18"`

  - `"user-profiles-2026-09-04"`

  - `"advisor-tool-2026-03-01"`

  - `"managed-agents-2026-04-01"`

  - `"dreaming-2026-04-21"`

  - `"thinking-token-count-2026-05-13"`

  - `"server-side-fallback-2026-06-01"`

  - `"server-side-fallback-2026-07-01"`

  - `"fallback-credit-2026-06-01"`

  - `"fallback-credit-2026-07-01"`

  - `"agent-memory-2026-07-22"`

  - `"mid-conversation-tool-changes-2026-07-01"`

  - `"compact-2026-01-12"`

  - `"computer-use-2025-11-24"`

  - `"mcp-tunnels-2026-06-22"`

  - `"structured-outputs-2025-11-13"`

  - `"task-budgets-2026-03-13"`

  - `"thinking-display-updates-2026-08-18"`

  - `"mid-conversation-output-config-2026-07-01"`

  - `"thinking-binding-controls-2026-08-01"`

  - `"mid-conversation-system-clear-at-2026-08-21"`

  - `"compact-2026-09-04"`

  - `"inline-tools-2026-09-15"`

  - `"mcp-client-2026-09-15"`

  - `"ce-plugins-2026-09-01"`

  - `"spend-limit-reads-2026-09-26"`

  - `"telemetry-destinations-2026-08-11"`

  - `"webhooks-2026-10-07"`

  - `"admin-user-sign-out-2026-10-08"`

  - `"message-threads-2026-08-12"`

  - `"analytics-usage-cost-2026-08-24"`

  - `"experimental-claude-tag-2026-10-21"`

  - `"admin-ip-allowlist-2026-10-22"`

  - `"ce-claude-code-managed-settings-2026-10-06"`

  - `"ce-connectors-2026-09-16"`

  - `"ce-project-tags-2026-10-09"`

  - `"efs-2026-10-01"`

  - `"google-managed-data-controls-2026-09-01"`

  - `"mcp-client-2026-11-21"`

  - `"platform-efs-attestation-2026-11-05"`

  - `"resumption-2026-10-08"`

  - `"thinking-display-titles-2026-12-01"`

  - `"user-profiles-billing-2026-10-01"`

#### Returns

- `type: "federation_rule_workspace_deleted"`

  default: federation_rule_workspace_deleted

- `federation_rule_id: string`

  Tagged ID of the federation rule.

- `workspace_id: string`

  Tagged ID of the workspace named in the delete request. Removal is idempotent.

#### Errors

Any method can also return the general [HTTP errors](https://platform.claude.com/docs/en/api/errors?sdk=http).

Each code below is the value of `error.details.error_code` in the response body.

- `sandbox_egress_restricted` (HTTP status 403)

  The request came from a Claude sandbox with restricted network access, and such sandboxes are not allowed to make this request. Send it from outside the sandbox, or from a sandbox with unrestricted network access.

#### Example

```bash
curl https://api.anthropic.com/v1/organizations/federation_rules/$FEDERATION_RULE_ID/workspaces/$WORKSPACE_ID \
    -X DELETE \
    -H 'anthropic-version: 2026-10-21' \
    -H "Authorization: Bearer $ANTHROPIC_API_KEY"
```

##### Response (200)

```json
{
  "federation_rule_id": "federation_rule_id",
  "type": "federation_rule_workspace_deleted",
  "workspace_id": "workspace_id"
}
```
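
The enable and remove operations can be combined to move an explicit enablement from one workspace to another. The following is a sketch rather than a prescribed workflow: the function name is hypothetical, and `ACCESS_TOKEN` is an assumed variable name for an OAuth access token with the `org:admin` scope.

```bash
# Hypothetical helper. Assumes ACCESS_TOKEN holds an org:admin OAuth token.
# Usage: move_rule_enablement RULE_ID FROM_WORKSPACE_ID TO_WORKSPACE_ID
move_rule_enablement() {
  local rule_id="$1" from_id="$2" to_id="$3"
  local base="https://api.anthropic.com/v1/organizations/federation_rules/$rule_id/workspaces"

  # Without this guard, identical IDs would leave the workspace disabled.
  [ "$from_id" = "$to_id" ] && return 0

  # Enable the new workspace first; skip the removal if this fails.
  curl --fail --silent --show-error --output /dev/null "$base" \
      -H 'Content-Type: application/json' \
      -H 'anthropic-version: 2026-10-21' \
      -H "Authorization: Bearer $ACCESS_TOKEN" \
      -d "{\"workspace_id\": \"$to_id\"}" || return 1

  # Then remove the old enablement.
  curl --fail --silent --show-error --output /dev/null "$base/$from_id" \
      -X DELETE \
      -H 'anthropic-version: 2026-10-21' \
      -H "Authorization: Bearer $ACCESS_TOKEN"
}
```

Both calls are idempotent, so the function can be rerun after a partial failure. Token exchange into the new workspace still requires the target service account to be a member of it.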