---
title: Run Deployment Now
url: https://platform.claude.com/docs/en/api/beta/deployments/run
---

# Run Deployment Now

**POST** `/v1/deployments/{deployment_id}/run`

Runs the deployment immediately and returns the resulting deployment run record.

## Path parameters

- `deployment_id: string`

  Unique identifier of the deployment to run.

## Headers

- `"anthropic-version": optional string`

  The version of the Claude API you want to use.

  Read more in the [versioning and version history documentation](https://platform.claude.com/docs/en/api/versioning?sdk=http).

- `"anthropic-beta": optional array of AnthropicBeta`

  Although the header is typed as optional, this endpoint is in beta, so requests must include `managed-agents-2026-04-01` in it.

  - `string`

  - `"computer-use-2024-10-22"`

  - `"computer-use-2025-01-24"`

  - `"output-128k-2025-02-19"`

  - `"mcp-client-2025-04-04"`

  - `"mcp-client-2025-11-20"`

  - `"dev-full-thinking-2025-05-14"`

  - `"interleaved-thinking-2025-05-14"`

  - `"code-execution-2025-05-22"`

  - `"context-1m-2025-08-07"`

  - `"context-management-2025-06-27"`

  - `"model-context-window-exceeded-2025-08-26"`

  - `"fast-mode-2026-02-01"`

  - `"output-300k-2026-03-24"`

  - `"user-profiles-2026-03-24"`

  - `"user-profiles-2026-08-18"`

  - `"user-profiles-2026-09-04"`

  - `"advisor-tool-2026-03-01"`

  - `"managed-agents-2026-04-01"`

  - `"dreaming-2026-04-21"`

  - `"thinking-token-count-2026-05-13"`

  - `"server-side-fallback-2026-06-01"`

  - `"server-side-fallback-2026-07-01"`

  - `"fallback-credit-2026-06-01"`

  - `"fallback-credit-2026-07-01"`

  - `"agent-memory-2026-07-22"`

  - `"mid-conversation-tool-changes-2026-07-01"`

  - `"compact-2026-01-12"`

  - `"computer-use-2025-11-24"`

  - `"mcp-tunnels-2026-06-22"`

  - `"structured-outputs-2025-11-13"`

  - `"task-budgets-2026-03-13"`

  - `"thinking-display-updates-2026-08-18"`

  - `"mid-conversation-output-config-2026-07-01"`

  - `"thinking-binding-controls-2026-08-01"`

  - `"mid-conversation-system-clear-at-2026-08-21"`

  - `"compact-2026-09-04"`

  - `"inline-tools-2026-09-15"`

  - `"mcp-client-2026-09-15"`

  - `"ce-plugins-2026-09-01"`

  - `"spend-limit-reads-2026-09-26"`

  - `"telemetry-destinations-2026-08-11"`

  - `"webhooks-2026-10-07"`

  - `"admin-user-sign-out-2026-10-08"`

  - `"message-threads-2026-08-12"`

  - `"analytics-usage-cost-2026-08-24"`

  - `"experimental-claude-tag-2026-10-21"`

  - `"admin-ip-allowlist-2026-10-22"`

  - `"ce-claude-code-managed-settings-2026-10-06"`

  - `"ce-connectors-2026-09-16"`

  - `"ce-project-tags-2026-10-09"`

  - `"efs-2026-10-01"`

  - `"google-managed-data-controls-2026-09-01"`

  - `"mcp-client-2026-11-21"`

  - `"platform-efs-attestation-2026-11-05"`

  - `"resumption-2026-10-08"`

  - `"thinking-display-titles-2026-12-01"`

  - `"user-profiles-billing-2026-10-01"`

- `"anthropic-workspace-id": optional string`

  Optional header to select the Workspace for this request. The value is a Workspace ID (for example, `wrkspc_011CZkZaBF1tNoB5wlCeusgy`).

  Only needed for credentials that can act on more than one Workspace. A credential that belongs to a specific Workspace may omit it; if sent, it must match that Workspace.
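
The header rules above can be sketched as a small helper that always sends the required beta value and adds the Workspace header only when an ID is supplied. `run_headers` and `curl_args` are hypothetical names, and joining several beta values with commas is an assumption of this sketch.

```bash
# Hypothetical helper: prints one request header per line.
# Usage: run_headers <version> [workspace_id] [extra_beta ...]
run_headers() {
  local version="$1" workspace_id="${2:-}"
  local betas="managed-agents-2026-04-01" # always required by this endpoint
  local beta
  for beta in "${@:3}"; do
    betas+=",$beta" # assumption: multiple beta values are comma-separated
  done

  printf 'anthropic-version: %s\n' "$version"
  printf 'anthropic-beta: %s\n' "$betas"
  # Omit the Workspace header entirely when no ID was given.
  if [[ -n "$workspace_id" ]]; then
    printf 'anthropic-workspace-id: %s\n' "$workspace_id"
  fi
}

# Convert each header line into a "-H <header>" pair for curl.
curl_args=()
while IFS= read -r header; do
  curl_args+=(-H "$header")
done < <(run_headers 2026-10-21 wrkspc_011CZkZaBF1tNoB5wlCeusgy)

printf '%s\n' "${curl_args[@]}"
```

Passing `"${curl_args[@]}"` to `curl` keeps each header intact as a single argument. Authentication headers still need to be added separately.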

## Returns

- `BetaManagedAgentsDeploymentRun object`

  A persistent, append-only record of a single deployment execution. It records whether session creation succeeded or failed; it does not track the session's lifecycle afterward.

  - `type: "deployment_run"`

  - `id: string`

    Unique identifier for this run (`drun_...`).

  - `agent: BetaManagedAgentsAgentReference`

    Snapshot of the agent at the time the run fired. Always fully resolved, because deployments pin both the agent and its version.

    - `type: "agent"`

    - `id: string`

    - `version: number`

      format: int32

  - `created_at: string`

    Time this run record was persisted.

    format: date-time

  - `deployment_id: string`

    ID of the deployment that produced this run.

  - `error: BetaManagedAgentsEnvironmentArchivedRunErrorObject or BetaManagedAgentsAgentArchivedRunErrorObject or BetaManagedAgentsEnvironmentNotFoundRunErrorObject or 13 more or null`

    Populated when session creation fails; null on success. Exactly one of `session_id` or `error` is non-null.

    - `BetaManagedAgentsEnvironmentArchivedRunErrorObject object`

      The deployment's environment was archived.

      - `type: "environment_archived_error"`

      - `message: string`

        Human-readable error description.

    - `BetaManagedAgentsAgentArchivedRunErrorObject object`

      The deployment's agent was archived.

      - `type: "agent_archived_error"`

      - `message: string`

        Human-readable error description.

    - `BetaManagedAgentsEnvironmentNotFoundRunErrorObject object`

      The deployment's environment no longer exists.

      - `type: "environment_not_found_error"`

      - `message: string`

        Human-readable error description.

    - `BetaManagedAgentsVaultNotFoundRunErrorObject object`

      A vault referenced by the deployment no longer exists.

      - `type: "vault_not_found_error"`

      - `message: string`

        Human-readable error description.

    - `BetaManagedAgentsVaultArchivedRunErrorObject object`

      A vault referenced by the deployment is archived.

      - `type: "vault_archived_error"`

      - `message: string`

        Human-readable error description.

    - `BetaManagedAgentsFileNotFoundRunErrorObject object`

      A file resource referenced by the deployment no longer exists.

      - `type: "file_not_found_error"`

      - `message: string`

        Human-readable error description.

    - `BetaManagedAgentsMemoryStoreArchivedRunErrorObject object`

      A memory store referenced by the deployment is archived.

      - `type: "memory_store_archived_error"`

      - `message: string`

        Human-readable error description.

    - `BetaManagedAgentsSkillNotFoundRunErrorObject object`

      A skill referenced by the deployment's agent no longer exists.

      - `type: "skill_not_found_error"`

      - `message: string`

        Human-readable error description.

    - `BetaManagedAgentsSessionResourceNotFoundRunErrorObject object`

      A referenced resource no longer exists and its kind was not reported.

      - `type: "session_resource_not_found_error"`

      - `message: string`

        Human-readable error description.

    - `BetaManagedAgentsWorkspaceArchivedRunErrorObject object`

      The deployment's workspace was archived.

      - `type: "workspace_archived_error"`

      - `message: string`

        Human-readable error description.

    - `BetaManagedAgentsOrganizationDisabledRunErrorObject object`

      The deployment's organization is disabled.

      - `type: "organization_disabled_error"`

      - `message: string`

        Human-readable error description.

    - `BetaManagedAgentsSessionRateLimitedRunErrorObject object`

      Session creation was rejected due to rate limiting. The schedule keeps firing; subsequent runs may succeed.

      - `type: "session_rate_limited_error"`

      - `message: string`

        Human-readable error description.

    - `BetaManagedAgentsSessionCreationRejectedRunErrorObject object`

      The session creation request was rejected with a non-retryable validation error.

      - `type: "session_creation_rejected_error"`

      - `message: string`

        Human-readable error description.

    - `BetaManagedAgentsUnknownRunErrorObject object`

      An unknown or unexpected error caused the run to fail. This is the fallback variant; clients that do not recognize a new error type can match on `message` alone.

      - `type: "unknown_error"`

      - `message: string`

        Human-readable error description.

    - `BetaManagedAgentsSelfHostedResourcesUnsupportedRunErrorObject object`

      The deployment configures resources, but its environment is self-hosted and cannot mount them.

      - `type: "self_hosted_resources_unsupported_error"`

      - `message: string`

        Human-readable error description.

    - `BetaManagedAgentsMCPEgressBlockedRunErrorObject object`

      An MCP server host used by the deployment's agent is blocked by the environment's network policy.

      - `type: "mcp_egress_blocked_error"`

      - `message: string`

        Human-readable error description.

  - `session_id: string or null`

    Populated when session creation succeeds; null on failure. Exactly one of `session_id` or `error` is non-null.

  - `trigger_context: BetaManagedAgentsTriggerContext`

    What triggered this run and trigger-specific metadata.

    - `BetaManagedAgentsScheduleTriggerContext object`

      The run was fired by the deployment's cron schedule.

      - `type: "schedule"`

      - `scheduled_at: string`

        The UTC instant at which the cron expression matched in the configured timezone, before jitter is applied. At most one run is recorded per (`deployment_id`, `scheduled_at`) pair.

        format: date-time

    - `BetaManagedAgentsManualTriggerContext object`

      The run was started manually by creating a session directly against the deployment.

      - `type: "manual"`
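
A client consuming these records usually needs to decide what to do about an `error.type` and how to identify a run uniquely. The following is a minimal sketch of both. The function names, the action labels, and the grouping of error types are assumptions for illustration; only the `type` values, the rate-limit and non-retryable behavior, and the (`deployment_id`, `scheduled_at`) uniqueness rule come from the schema above.

```bash
# Hypothetical helper: maps an error.type value to an assumed action label.
next_step() {
  case "$1" in
    session_rate_limited_error)
      echo "retry-later" ;;       # subsequent runs may succeed
    session_creation_rejected_error)
      echo "do-not-retry" ;;      # non-retryable validation error
    *_archived_error | *_not_found_error)
      echo "fix-reference" ;;     # something the deployment uses is archived or gone
    organization_disabled_error | self_hosted_resources_unsupported_error | mcp_egress_blocked_error)
      echo "fix-configuration" ;; # assumption: needs an account or environment change
    *)
      echo "inspect-message" ;;   # unknown_error or a type this client does not know
  esac
}

# Hypothetical helper: builds a key for de-duplicating stored runs.
# Usage: run_key <run_id> <deployment_id> <trigger_type> [scheduled_at]
run_key() {
  local run_id="$1" deployment_id="$2" trigger_type="$3" scheduled_at="${4:-}"
  if [[ "$trigger_type" == "schedule" ]]; then
    # At most one run exists per (deployment_id, scheduled_at) pair.
    echo "${deployment_id}@${scheduled_at}"
  else
    # Manual runs carry no scheduled_at, so fall back to the run ID.
    echo "$run_id"
  fi
}

next_step vault_archived_error # prints "fix-reference"
```

The catch-all branch lets the client keep working when new error types appear.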

## Example

```bash
# Requires DEPLOYMENT_ID and ANTHROPIC_API_KEY. The request has no body.
curl "https://api.anthropic.com/v1/deployments/$DEPLOYMENT_ID/run" \
    -X POST \
    -H 'Content-Length: 0' \
    -H 'anthropic-version: 2026-10-21' \
    -H 'anthropic-beta: managed-agents-2026-04-01' \
    -H "Authorization: Bearer $ANTHROPIC_API_KEY"
```

### Response (200)

```json
{
  "id": "id",
  "agent": {
    "id": "agent_011CZkYqphY8vELVzwCUpqiQ",
    "type": "agent",
    "version": 1
  },
  "created_at": "2019-12-27T18:11:19.117Z",
  "deployment_id": "deployment_id",
  "error": {
    "message": "message",
    "type": "environment_archived_error"
  },
  "session_id": "session_id",
  "trigger_context": {
    "scheduled_at": "2019-12-27T18:11:19.117Z",
    "type": "schedule"
  },
  "type": "deployment_run"
}
```
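
Because the run record captures session creation failures as well as successes, it is safer to inspect `error` and `session_id` than to rely on the HTTP status alone. This sketch does so with Bash pattern matching to avoid dependencies. `run_outcome` and the sample value `example_session` are hypothetical, and it assumes every error `type` ends in `_error`, as all the listed ones do.

```bash
# Hypothetical helper: summarizes a deployment run response body.
# Exit status: 0 = session created, 1 = creation failed, 2 = unrecognized body.
run_outcome() {
  local body="$1"
  # Assumption: error types end in "_error"; other "type" fields do not.
  local error_re='"type":[[:space:]]*"([a-z_]+_error)"'
  # Matches only a string value, so "session_id": null is skipped.
  local session_re='"session_id":[[:space:]]*"([^"]+)"'

  if [[ $body =~ $error_re ]]; then
    echo "failed: ${BASH_REMATCH[1]}"
    return 1
  elif [[ $body =~ $session_re ]]; then
    echo "session: ${BASH_REMATCH[1]}"
  else
    echo "unrecognized response"
    return 2
  fi
}

# Abbreviated sample body with a made-up session ID.
sample='{"error": null, "session_id": "example_session", "type": "deployment_run"}'
run_outcome "$sample" # prints "session: example_session"
```

For anything beyond a quick script, a real JSON parser such as `jq` is more robust than pattern matching.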

## Example (Claude Platform on AWS)

```bash
# Signs the request with AWS SigV4 using the AWS credentials in the environment.
curl "https://aws-external-anthropic.$AWS_REGION.api.aws/v1/deployments/$DEPLOYMENT_ID/run" \
    -X POST \
    -H 'anthropic-version: 2026-10-21' \
    -H 'anthropic-beta: managed-agents-2026-04-01' \
    --aws-sigv4 "aws:amz:$AWS_REGION:aws-external-anthropic" \
    --user "$AWS_ACCESS_KEY_ID:$AWS_SECRET_ACCESS_KEY" \
    -H "x-amz-security-token: $AWS_SESSION_TOKEN" \
    -H "anthropic-workspace-id: $ANTHROPIC_AWS_WORKSPACE_ID"
```

## Example (Google Cloud, Anthropic managed)

```bash
# Authenticates with an Application Default Credentials access token from gcloud.
curl "https://claude.googleapis.com/v1/projects/$ANTHROPIC_GOOGLE_CLOUD_PROJECT/locations/global/workspaces/$ANTHROPIC_GOOGLE_CLOUD_WORKSPACE_ID/invoke/v1/deployments/$DEPLOYMENT_ID/run" \
    -X POST \
    -H 'Content-Length: 0' \
    -H 'anthropic-version: 2026-10-21' \
    -H 'anthropic-beta: managed-agents-2026-04-01' \
    -H "Authorization: Bearer $(gcloud auth application-default print-access-token)"
```
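
All three examples share the path `/v1/deployments/{deployment_id}/run` and differ in base URL and authentication. A script that targets more than one platform could build the URL as sketched here. The base URLs and variable names come from the examples above; `run_url`, the platform labels, and the sample deployment ID are hypothetical.

```bash
# Hypothetical helper: prints the run URL for a platform.
# Usage: run_url <anthropic|aws|google> <deployment_id>
run_url() {
  local platform="$1" deployment_id="$2" base
  # ${VAR:?} aborts with an error if a required variable is unset or empty.
  case "$platform" in
    anthropic)
      base="https://api.anthropic.com" ;;
    aws)
      base="https://aws-external-anthropic.${AWS_REGION:?}.api.aws" ;;
    google)
      base="https://claude.googleapis.com/v1/projects/${ANTHROPIC_GOOGLE_CLOUD_PROJECT:?}"
      base+="/locations/global/workspaces/${ANTHROPIC_GOOGLE_CLOUD_WORKSPACE_ID:?}/invoke" ;;
    *)
      echo "unknown platform: $platform" >&2
      return 1 ;;
  esac
  printf '%s/v1/deployments/%s/run\n' "$base" "$deployment_id"
}

# Prints https://api.anthropic.com/v1/deployments/example_deployment/run
run_url anthropic example_deployment
```

Authentication is left out on purpose, since each platform uses a different mechanism (API key, SigV4 signing, or a Google Cloud access token).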