---
title: Send Events (Amazon Bedrock)
url: https://platform.claude.com/docs/en/api/beta/bedrock/sessions/events/send
---

# Send Events (Amazon Bedrock)

**POST** `/anthropic/v1/sessions/{session_id}/events`

Sends events to the session. Unless the request holds only `user.interrupt` events, it tries to start the session's sandbox if none is running.

In a session that has an `s3_mount` or `s3_object` resource, the request does not wait for the sandbox and succeeds even if the sandbox does not start. In such a session, `session.error` events report a failed mount, a failed copy, or a `working_directory` that cannot be created, and they can also report other causes. The session keeps the messages it accepted even if the sandbox does not start, so do not send them again.

In a session with no S3 resource and no S3 skills folder, the request can wait for the sandbox and fail if the sandbox does not start.
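
An interrupt-only request is the one case that does not try to start the sandbox. The following is a minimal sketch of such a request body. The helper name `interrupt_body` is hypothetical, and it assumes the thread ID needs no JSON escaping.

```bash
# Hypothetical helper: print a request body that holds only a user.interrupt.
# Usage: interrupt_body [session_thread_id]
interrupt_body() {
  if [ -n "${1:-}" ]; then
    # Interrupt only the named thread.
    # Assumption: the thread ID needs no JSON escaping.
    printf '{"events":[{"type":"user.interrupt","session_thread_id":"%s"}]}\n' "$1"
  else
    # Omit session_thread_id: interrupt every non-archived thread,
    # or the primary thread alone in a single-agent session.
    printf '{"events":[{"type":"user.interrupt"}]}\n'
  fi
}
```

Pass the output to `curl`, for example with `-d "$(interrupt_body)"`.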

## Path parameters

- `session_id: string`

  Session ID to send events to.

## Headers

- `"anthropic-version": optional string`

  The version of the Claude API you want to use.

  Read more about [versioning and our version history](https://platform.claude.com/docs/en/api/versioning?sdk=http).

- `"anthropic-beta": optional array of AnthropicBeta`

  This endpoint is in beta: requests must send `managed-agents-2026-04-01` in this header.

  - `string`

  - `"computer-use-2024-10-22"`

  - `"computer-use-2025-01-24"`

  - `"output-128k-2025-02-19"`

  - `"mcp-client-2025-04-04"`

  - `"mcp-client-2025-11-20"`

  - `"dev-full-thinking-2025-05-14"`

  - `"interleaved-thinking-2025-05-14"`

  - `"code-execution-2025-05-22"`

  - `"context-1m-2025-08-07"`

  - `"context-management-2025-06-27"`

  - `"model-context-window-exceeded-2025-08-26"`

  - `"fast-mode-2026-02-01"`

  - `"output-300k-2026-03-24"`

  - `"user-profiles-2026-03-24"`

  - `"user-profiles-2026-08-18"`

  - `"user-profiles-2026-09-04"`

  - `"advisor-tool-2026-03-01"`

  - `"managed-agents-2026-04-01"`

  - `"dreaming-2026-04-21"`

  - `"thinking-token-count-2026-05-13"`

  - `"server-side-fallback-2026-06-01"`

  - `"server-side-fallback-2026-07-01"`

  - `"fallback-credit-2026-06-01"`

  - `"fallback-credit-2026-07-01"`

  - `"agent-memory-2026-07-22"`

  - `"mid-conversation-tool-changes-2026-07-01"`

  - `"compact-2026-01-12"`

  - `"computer-use-2025-11-24"`

  - `"mcp-tunnels-2026-06-22"`

  - `"structured-outputs-2025-11-13"`

  - `"task-budgets-2026-03-13"`

  - `"thinking-display-updates-2026-08-18"`

  - `"mid-conversation-output-config-2026-07-01"`

  - `"thinking-binding-controls-2026-08-01"`

  - `"mid-conversation-system-clear-at-2026-08-21"`

  - `"compact-2026-09-04"`

  - `"inline-tools-2026-09-15"`

  - `"mcp-client-2026-09-15"`

  - `"ce-plugins-2026-09-01"`

  - `"spend-limit-reads-2026-09-26"`

  - `"telemetry-destinations-2026-08-11"`

  - `"webhooks-2026-10-07"`

  - `"admin-user-sign-out-2026-10-08"`

  - `"message-threads-2026-08-12"`

  - `"analytics-usage-cost-2026-08-24"`

  - `"experimental-claude-tag-2026-10-21"`

  - `"admin-ip-allowlist-2026-10-22"`

  - `"ce-claude-code-managed-settings-2026-10-06"`

  - `"ce-connectors-2026-09-16"`

  - `"ce-project-tags-2026-10-09"`

  - `"efs-2026-10-01"`

  - `"google-managed-data-controls-2026-09-01"`

  - `"mcp-client-2026-11-21"`

  - `"platform-efs-attestation-2026-11-05"`

  - `"resumption-2026-10-08"`

  - `"thinking-display-titles-2026-12-01"`

  - `"user-profiles-billing-2026-10-01"`
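
Because every request must send `managed-agents-2026-04-01`, it can help to build the header in one place. This is a minimal sketch that assumes the array is sent as a comma-separated header value. The helper name `beta_header` is hypothetical.

```bash
# Hypothetical helper: print an anthropic-beta header line that always
# includes the required beta, followed by any extra beta names.
# Assumption: multiple values are joined with commas.
beta_header() {
  required='managed-agents-2026-04-01'
  value=$required
  for beta in "$@"; do
    # Skip the required beta so it is not listed twice.
    if [ "$beta" != "$required" ]; then
      value="$value,$beta"
    fi
  done
  printf 'anthropic-beta: %s\n' "$value"
}
```

Use it as `-H "$(beta_header)"`, adding extra beta names as arguments only when you need them.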

## Body parameters

- `events: array of BetaManagedAgentsBedrockEventParams`

  Events to send to the `session`, applied in order. Maximum 1000 events.

  - `BetaManagedAgentsBedrockUserMessageEventParams object`

    Parameters for sending a user message to the session.

    - `type: "user.message"`

    - `content: array of BetaManagedAgentsBedrockUserContentBlock`

      Array of content blocks for the user message.

      - `BetaManagedAgentsTextBlock object`

        Regular text content.

        - `type: "text"`

        - `text: string`

          The text content.

          minLength: 1

      - `BetaManagedAgentsBedrockImageBlock object`

        Image content, specified directly as base64 data. Amazon Bedrock does not accept an image by URL or by file ID.

        - `type: "image"`

        - `source: BetaManagedAgentsBedrockImageSource`

          The source of the image data.

          - `BetaManagedAgentsBase64ImageSource object`

            Base64-encoded image data.

            - `type: "base64"`

            - `data: string`

              Base64-encoded image data.

              minLength: 1

            - `media_type: string`

              MIME type of the image (e.g., "image/png", "image/jpeg", "image/gif", "image/webp").

              minLength: 1

      - `BetaManagedAgentsBedrockDocumentBlock object`

        Document content, specified directly as base64 data or as text. Amazon Bedrock does not accept a document by URL or by file ID. A base64 document must be a PDF, with `media_type` set to `application/pdf`.

        - `type: "document"`

        - `source: BetaManagedAgentsBedrockDocumentSource`

          The source of the document data.

          - `BetaManagedAgentsBase64DocumentSource object`

            Base64-encoded document data.

            - `type: "base64"`

            - `data: string`

              Base64-encoded document data.

              minLength: 1

            - `media_type: string`

              MIME type of the document (e.g., "application/pdf").

              minLength: 1

          - `BetaManagedAgentsPlainTextDocumentSource object`

            Plain text document content.

            - `type: "text"`

            - `data: string`

              The plain text content.

              minLength: 1

            - `media_type: "text/plain"`

              MIME type of the text content. Must be "text/plain".

        - `context: optional string or null`

          Additional context about the document for the model.

        - `title: optional string or null`

          The title of the document.

  - `BetaManagedAgentsUserInterruptEventParams object`

    Parameters for sending an interrupt to pause the agent.

    - `type: "user.interrupt"`

    - `session_thread_id: optional string or null`

      If absent, interrupts every non-archived thread in a multiagent session (or the primary alone in a single-agent session). If present, interrupts only the named thread.

  - `BetaManagedAgentsUserToolConfirmationEventParams object`

    Parameters for confirming or denying a tool execution request.

    - `type: "user.tool_confirmation"`

    - `result: "allow" or "deny"`

      The confirmation result: `allow` or `deny`.

      - `"allow"`

      - `"deny"`

    - `tool_use_id: string`

      The ID of the `agent.tool_use`, `agent.mcp_tool_use`, or `agent.custom_tool_use` event this confirmation answers. That event has `evaluated_permission` set to `ask`. Answer as soon as it arrives. A `session.status_idle` [event's](https://platform.claude.com/docs/en/api/beta/sessions/events/list?sdk=http#beta_managed_agents_session_requires_action.event_ids) `stop_reason.event_ids` field can also list the ID, but that event can arrive much later, or never.

      minLength: 1, maxLength: 128

    - `deny_message: optional string or null`

      Optional message providing context for a `deny` decision. Allowed only when `result` is `deny`.

      maxLength: 10000

  - `BetaManagedAgentsUserCustomToolResultEventParams object`

    Parameters for providing the result of a custom tool execution.

    - `type: "user.custom_tool_result"`

    - `custom_tool_use_id: string`

      The ID of the `agent.custom_tool_use` event this result corresponds to. A `session.status_idle` [event's](https://platform.claude.com/docs/en/api/beta/sessions/events/list?sdk=http#beta_managed_agents_session_requires_action.event_ids) `stop_reason.event_ids` field can also list the ID, but that event can arrive much later, or never.

      minLength: 1, maxLength: 128

    - `content: optional array of BetaManagedAgentsTextBlock or BetaManagedAgentsImageBlock or BetaManagedAgentsDocumentBlock or BetaManagedAgentsSearchResultBlock`

      The result content returned by the tool.

      - `BetaManagedAgentsTextBlock object`

        Regular text content.

      - `BetaManagedAgentsImageBlock object`

        Image content, specified directly as base64 data or referenced by URL or file ID.

        - `type: "image"`

        - `source: BetaManagedAgentsBase64ImageSource or BetaManagedAgentsURLImageSource or BetaManagedAgentsFileImageSource`

          The source of the image data.

          - `BetaManagedAgentsBase64ImageSource object`

            Base64-encoded image data.

          - `BetaManagedAgentsURLImageSource object`

            Image referenced by URL.

            - `type: "url"`

            - `url: string`

              URL of the image to fetch.

              minLength: 1

          - `BetaManagedAgentsFileImageSource object`

            Image referenced by file ID.

            - `type: "file"`

            - `file_id: string`

              ID of a previously uploaded file.

              minLength: 1

      - `BetaManagedAgentsDocumentBlock object`

        Document content, specified directly as base64 data or as text, or referenced by URL or file ID.

        - `type: "document"`

        - `source: BetaManagedAgentsBase64DocumentSource or BetaManagedAgentsPlainTextDocumentSource or BetaManagedAgentsURLDocumentSource or BetaManagedAgentsFileDocumentSource`

          The source of the document data.

          - `BetaManagedAgentsBase64DocumentSource object`

            Base64-encoded document data.

          - `BetaManagedAgentsPlainTextDocumentSource object`

            Plain text document content.

          - `BetaManagedAgentsURLDocumentSource object`

            Document referenced by URL.

            - `type: "url"`

            - `url: string`

              URL of the document to fetch.

              minLength: 1

          - `BetaManagedAgentsFileDocumentSource object`

            Document referenced by file ID.

            - `type: "file"`

            - `file_id: string`

              ID of a previously uploaded file.

              minLength: 1

        - `context: optional string or null`

          Additional context about the document for the model.

        - `title: optional string or null`

          The title of the document.

      - `BetaManagedAgentsSearchResultBlock object`

        A block containing a web search result.

        - `type: "search_result"`

        - `citations: BetaManagedAgentsSearchResultCitations`

          Citation settings for this search result.

          - `enabled: boolean`

            Whether citations are enabled for this search result.

        - `content: array of BetaManagedAgentsSearchResultContent`

          Array of text content blocks from the search result.

          - `type: "text"`

          - `text: string`

            The text content.

            minLength: 1

        - `source: string`

          The URL source of the search result.

          minLength: 1

        - `title: string`

          The title of the search result.

          minLength: 1

    - `is_error: optional boolean or null`

      Whether the tool execution resulted in an error.

  - `BetaManagedAgentsSystemMessageEventParams object`

    Privileged context for the accompanying turn and all subsequent turns. It is appended to the session's system context as a `role: "system"` turn and does not replace the top-level system prompt. A request can hold at most one: it must be the final event and immediately follow the `user.message`, `user.tool_result`, or `user.custom_tool_result` it accompanies. Supported only on models that accept mid-conversation system messages.

    - `type: "system.message"`

    - `content: array of BetaManagedAgentsSystemContentBlock`

      System content blocks to append. Text-only.

      - `type: "text"`

      - `text: string`

        The text content.

        minLength: 1

  - `BetaManagedAgentsBedrockUserMCPElicitationResponseEventParams object`

    Parameters for answering an `agent.mcp_elicitation` event. Your application must send this event while signed in as the person who created the session. Signing in at the link does not complete a consent. After the sign-in, the browser returns to your application, and your application reports that return on a route that AWS defines, using the credentials of whoever is signed in to your application in that browser.

    Send `accept` after that step, or in the other cases listed under `accept`. Amazon Bedrock can also send `accept` after that step, as the person. A second answer has no effect, so your application can always send its own. Send `decline` if the person says no, and `cancel` if the person leaves without choosing. An answer, an interrupt, an archive, or a delete does not disable the link or revoke a consent.

    The service applies only the first answer, and a 200 response does not show that it applied yours. On a session that accepts events, a repeated answer and an answer sent after the call has ended both get a 200 response. To find the applied answer, look in the session's event list (not a child thread's) for an event with this `mcp_elicitation_id`. If there is none, the elicitation is still waiting only if its ID is in `stop_reason.event_ids` of the latest status event of a thread that is not `terminated`.

    A send-events request that holds this event can also hold other `user.mcp_elicitation_response` events and `user.interrupt` events. It fails with a 400 error if it holds any other type. Events apply in the order sent, so an `accept` followed by a `user.interrupt` that reaches the thread results in no tool call. If the service does not support MCP elicitation, a request that holds this event fails with a 400 error.

    - `type: "user.mcp_elicitation_response"`

    - `mcp_elicitation_id: string`

      The ID of the `agent.mcp_elicitation` event to answer: 1-128 characters, starting with `sevt_`. If the ID matches no such event in the session, the request fails with a 400 error. When the error has details, `error.details.error_code` is `mcp_elicitation_not_found`.

      minLength: 1, maxLength: 128, pattern: ^sevt_

    - `response: BetaManagedAgentsBedrockMCPElicitationResponse`

      The answer, as an object with `type` set to `accept`, `decline` or `cancel`, for example `{"type": "accept"}`.

      - `BetaManagedAgentsBedrockMCPElicitationAccept object`

        Send this in any of three cases: your application has completed the consent (see the parameters of `user.mcp_elicitation_response`), the person has already given the same consent at a different link, or the person needs a new link. The service then repeats the tool call with the same input and does not write a second `agent.mcp_tool_use` event. If the tool has since been removed or disabled, or the `mcp_servers` entry of that name has changed, the service does not make the call, and the tool call ends with an error result. If the first call already changed something, that change can happen twice. `accept` does not show that the consent succeeded: only the MCP server knows that, and it can ask again with a new `agent.mcp_elicitation`.

        - `type: "accept"`

      - `BetaManagedAgentsBedrockMCPElicitationDecline object`

        The person said no. The tool call ends with an error result.

        - `type: "decline"`

      - `BetaManagedAgentsBedrockMCPElicitationCancel object`

        The person left without choosing. The tool call ends with an error result.

        - `type: "cancel"`
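
A PDF in a `user.message` must be sent inline as base64 data. The following is a minimal sketch of that body. The helper name `pdf_message_body` and the prompt text are hypothetical, and it assumes a `base64` command is available.

```bash
# Hypothetical helper: print a user.message body with an inline PDF.
# Usage: pdf_message_body path/to/file.pdf
pdf_message_body() {
  # Assumption: a base64 command is installed.
  # Remove line wrapping so the data fits in one JSON string.
  data=$(base64 < "$1" | tr -d '\n')
  printf '{"events":[{"type":"user.message","content":['
  printf '{"type":"document","source":{"type":"base64","media_type":"application/pdf","data":"%s"}},' "$data"
  # Hypothetical prompt text.
  printf '{"type":"text","text":"Summarize this document."}]}]}\n'
}
```

Base64 bodies can be large, so writing the output to a file and sending it with `--data-binary @body.json` avoids command-line length limits.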
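
A `user.tool_confirmation` event accepts `deny_message` only when `result` is `deny`. This minimal sketch checks that rule before it builds the body. The helper names `json_escape` and `confirmation_body` are hypothetical, and the escaping assumes single-line text with no control characters.

```bash
# Hypothetical helper: escape backslashes and double quotes for JSON.
# Assumption: the text is a single line with no control characters.
json_escape() {
  printf '%s' "$1" | sed -e 's/\\/\\\\/g' -e 's/"/\\"/g'
}

# Hypothetical helper: print a user.tool_confirmation body.
# Usage: confirmation_body tool_use_id allow|deny [deny_message]
confirmation_body() {
  id=$1
  result=$2
  message=${3:-}
  case $result in
    allow|deny) ;;
    *) echo 'result must be allow or deny' >&2; return 1 ;;
  esac
  extra=''
  if [ -n "$message" ]; then
    # deny_message is allowed only with a deny result.
    if [ "$result" != deny ]; then
      echo 'deny_message requires result deny' >&2
      return 1
    fi
    extra=$(printf ',"deny_message":"%s"' "$(json_escape "$message")")
  fi
  printf '{"events":[{"type":"user.tool_confirmation","tool_use_id":"%s","result":"%s"%s}]}\n' \
    "$id" "$result" "$extra"
}
```

For arbitrary text, a real JSON encoder is safer than `json_escape`.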
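
A `system.message` must be the final event and immediately follow the event it accompanies. The following minimal sketch pairs one with a `user.custom_tool_result`. The helper name `tool_result_body` and both text values are hypothetical, and it assumes the session's model accepts mid-conversation system messages.

```bash
# Hypothetical helper: print a custom tool result followed by a system message.
# Usage: tool_result_body custom_tool_use_id
# Assumptions: the model accepts mid-conversation system messages, and the ID
# needs no JSON escaping. Both text values are hypothetical placeholders.
tool_result_body() {
  cat <<EOF
{
  "events": [
    {
      "type": "user.custom_tool_result",
      "custom_tool_use_id": "$1",
      "content": [{"type": "text", "text": "Claim 2291 is open."}],
      "is_error": false
    },
    {
      "type": "system.message",
      "content": [{"type": "text", "text": "Keep replies brief."}]
    }
  ]
}
EOF
}
```

The system message applies to this turn and all later turns, so send it only for context that should persist.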
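
A `user.mcp_elicitation_response` has two constraints that a client can check before sending: the form of its fields, and which event types can share the request. This is a minimal sketch of both checks. The helper names `elicitation_body` and `elicitation_batch_ok` are hypothetical.

```bash
# Hypothetical helper: print a user.mcp_elicitation_response body.
# Usage: elicitation_body mcp_elicitation_id accept|decline|cancel
elicitation_body() {
  id=$1
  answer=$2
  # The ID must start with sevt_ and be at most 128 characters long.
  case $id in
    sevt_*) ;;
    *) return 1 ;;
  esac
  [ "${#id}" -le 128 ] || return 1
  case $answer in
    accept|decline|cancel) ;;
    *) return 1 ;;
  esac
  printf '{"events":[{"type":"user.mcp_elicitation_response","mcp_elicitation_id":"%s","response":{"type":"%s"}}]}\n' \
    "$id" "$answer"
}

# Hypothetical helper: fail when an elicitation response is mixed with any
# event type other than user.interrupt.
# Usage: elicitation_batch_ok event_type...
elicitation_batch_ok() {
  has_response=no
  has_other=no
  for event_type in "$@"; do
    case $event_type in
      user.mcp_elicitation_response) has_response=yes ;;
      user.interrupt) ;;
      *) has_other=yes ;;
    esac
  done
  [ "$has_response" = no ] || [ "$has_other" = no ]
}
```

These checks cover only the request shape. They cannot tell whether the ID exists in the session or whether the service applied the answer.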

## Returns

- `BetaManagedAgentsSendBedrockSessionEvents object`

  Events that were successfully sent to the session.

  - `data: array of BetaManagedAgentsBedrockInputEvent`

    The events that were sent.

    - `BetaManagedAgentsBedrockUserMessageEvent object`

      A user message event in the session conversation.

      - `type: "user.message"`

      - `id: string`

        Unique identifier for this event.

        pattern: ^sevt_(local_)?01[1-9A-HJ-NP-Za-km-z]{22}$

      - `content: array of BetaManagedAgentsTextBlock or BetaManagedAgentsImageBlock or BetaManagedAgentsDocumentBlock or BetaManagedAgentsRedactedBlock`

        Array of content blocks comprising the user message.

        - `BetaManagedAgentsTextBlock object`

          Regular text content.

          - `type: "text"`

          - `text: string`

            The text content.

            minLength: 1

        - `BetaManagedAgentsImageBlock object`

          Image content, specified directly as base64 data or referenced by URL or file ID.

          - `type: "image"`

          - `source: BetaManagedAgentsBase64ImageSource or BetaManagedAgentsURLImageSource or BetaManagedAgentsFileImageSource`

            The source of the image data.

            - `BetaManagedAgentsBase64ImageSource object`

              Base64-encoded image data.

              - `type: "base64"`

              - `data: string`

                Base64-encoded image data.

                minLength: 1

              - `media_type: string`

                MIME type of the image (e.g., "image/png", "image/jpeg", "image/gif", "image/webp").

                minLength: 1

            - `BetaManagedAgentsURLImageSource object`

              Image referenced by URL.

              - `type: "url"`

              - `url: string`

                URL of the image to fetch.

                minLength: 1

            - `BetaManagedAgentsFileImageSource object`

              Image referenced by file ID.

              - `type: "file"`

              - `file_id: string`

                ID of a previously uploaded file.

                minLength: 1

        - `BetaManagedAgentsDocumentBlock object`

          Document content, specified directly as base64 data or as text, or referenced by URL or file ID.

          - `type: "document"`

          - `source: BetaManagedAgentsBase64DocumentSource or BetaManagedAgentsPlainTextDocumentSource or BetaManagedAgentsURLDocumentSource or BetaManagedAgentsFileDocumentSource`

            The source of the document data.

            - `BetaManagedAgentsBase64DocumentSource object`

              Base64-encoded document data.

              - `type: "base64"`

              - `data: string`

                Base64-encoded document data.

                minLength: 1

              - `media_type: string`

                MIME type of the document (e.g., "application/pdf").

                minLength: 1

            - `BetaManagedAgentsPlainTextDocumentSource object`

              Plain text document content.

              - `type: "text"`

              - `data: string`

                The plain text content.

                minLength: 1

              - `media_type: "text/plain"`

                MIME type of the text content. Must be "text/plain".

            - `BetaManagedAgentsURLDocumentSource object`

              Document referenced by URL.

              - `type: "url"`

              - `url: string`

                URL of the document to fetch.

                minLength: 1

            - `BetaManagedAgentsFileDocumentSource object`

              Document referenced by file ID.

              - `type: "file"`

              - `file_id: string`

                ID of a previously uploaded file.

                minLength: 1

          - `context: optional string or null`

            Additional context about the document for the model.

          - `title: optional string or null`

            The title of the document.

        - `BetaManagedAgentsRedactedBlock object`

          Placeholder for content withheld by Anthropic model policy.

          - `type: "redacted"`

      - `sent_by: BetaManagedAgentsCallerIdentity or null`

        The caller that sent this event. Null when no sender was recorded.

        - `BetaManagedAgentsPersonActor object`

          A person who signed in through an identity provider.

          - `type: "person_actor"`

          - `issuer: string`

            The person's identity provider.

            maxLength: 512

          - `subject: string`

            The person's subject at that identity provider.

            maxLength: 1024

        - `BetaManagedAgentsRoleActor object`

          An IAM role.

          - `type: "role_actor"`

          - `arn: string`

            The IAM role's ARN.

            maxLength: 768

          - `role_id: string`

            The IAM role's unique ID.

            maxLength: 128

        - `BetaManagedAgentsIAMUserActor object`

          An IAM user.

          - `type: "iam_user_actor"`

          - `arn: string`

            The IAM user's ARN at the time of the request. Renaming the user changes its ARN but not its ID.

            maxLength: 768

          - `iam_user_id: string`

            The IAM user's unique ID.

            maxLength: 128

        - `BetaManagedAgentsRootUserActor object`

          The root user of an AWS account.

          - `type: "root_user_actor"`

          - `arn: string`

            The root user's ARN.

            maxLength: 768

      - `processed_at: optional string`

        Timestamp when the agent finished processing this message. Omitted while the event is queued.

        format: date-time

    - `BetaManagedAgentsBedrockUserInterruptEvent object`

      An interrupt event that pauses agent execution and returns control to the user.

      - `type: "user.interrupt"`

      - `id: string`

        Unique identifier for this event.

        pattern: ^sevt_(local_)?01[1-9A-HJ-NP-Za-km-z]{22}$

      - `sent_by: BetaManagedAgentsCallerIdentity or null`

        The caller that sent this event. Null when no sender was recorded.

      - `processed_at: optional string`

        Timestamp when the interrupt was processed. Omitted while the event is queued.

        format: date-time

      - `session_thread_id: optional string`

        If absent, interrupts every non-archived thread in a multiagent session (or the primary alone in a single-agent session). If present, interrupts only the named thread.

        pattern: ^sthr_(local_)?01[1-9A-HJ-NP-Za-km-z]{22}$

    - `BetaManagedAgentsBedrockUserToolConfirmationEvent object`

      A tool confirmation event that approves or denies a pending tool execution.

      - `type: "user.tool_confirmation"`

      - `id: string`

        Unique identifier for this event.

        pattern: ^sevt_(local_)?01[1-9A-HJ-NP-Za-km-z]{22}$

      - `result: "allow" or "deny"`

        The confirmation result: `allow` or `deny`.

        - `"allow"`

        - `"deny"`

      - `sent_by: BetaManagedAgentsCallerIdentity or null`

        The caller that sent this event. Null when no sender was recorded.

      - `tool_use_id: string`

        The ID of the `agent.tool_use`, `agent.mcp_tool_use`, or `agent.custom_tool_use` event this confirmation answers. That event has `evaluated_permission` set to `ask`. A `session.status_idle` event's `stop_reason.event_ids` field can also list the ID, but that event can arrive much later, or never.

        pattern: ^(sevt_|toolu_)[A-Za-z0-9_-]+$

      - `deny_message: optional string`

        Message providing context for a `deny` decision.

      - `processed_at: optional string`

        Timestamp when the confirmation was processed. Omitted while the event is queued.

        format: date-time

      - `session_thread_id: optional string`

        Set by the server to the subagent thread this confirmation was routed to. Omitted when it was routed to the primary thread.

        pattern: ^sthr_(local_)?01[1-9A-HJ-NP-Za-km-z]{22}$

    - `BetaManagedAgentsBedrockUserCustomToolResultEvent object`

      Event sent by the client providing the result of a custom tool execution.

      - `type: "user.custom_tool_result"`

      - `id: string`

        Unique identifier for this event.

        pattern: ^sevt_(local_)?01[1-9A-HJ-NP-Za-km-z]{22}$

      - `custom_tool_use_id: string`

        The ID of the `agent.custom_tool_use` event this result corresponds to. A `session.status_idle` event's `stop_reason.event_ids` field can also list the ID, but that event can arrive much later, or never.

      - `sent_by: BetaManagedAgentsCallerIdentity or null`

        The caller that sent this event. Null when no sender was recorded.

      - `content: optional array of BetaManagedAgentsTextBlock or BetaManagedAgentsImageBlock or BetaManagedAgentsDocumentBlock or BetaManagedAgentsSearchResultBlock`

        The result content returned by the tool.

        - `BetaManagedAgentsTextBlock object`

          Regular text content.

        - `BetaManagedAgentsImageBlock object`

          Image content, specified directly as base64 data or referenced by URL or file ID.

        - `BetaManagedAgentsDocumentBlock object`

          Document content, specified directly as base64 data or as text, or referenced by URL or file ID.

        - `BetaManagedAgentsSearchResultBlock object`

          A block containing a web search result.

          - `type: "search_result"`

          - `citations: BetaManagedAgentsSearchResultCitations`

            Citation settings for this search result.

            - `enabled: boolean`

              Whether citations are enabled for this search result.

          - `content: array of BetaManagedAgentsSearchResultContent`

            Array of text content blocks from the search result.

            - `type: "text"`

            - `text: string`

              The text content.

              minLength: 1

          - `source: string`

            The URL source of the search result.

            minLength: 1

          - `title: string`

            The title of the search result.

            minLength: 1

      - `is_error: optional boolean`

        Whether the tool execution resulted in an error.

      - `processed_at: optional string`

        Timestamp when this result was processed. Omitted while the event is queued.

        format: date-time

      - `session_thread_id: optional string`

        Set by the server to the subagent thread this result was routed to. Omitted when it was routed to the primary thread.

        pattern: ^sthr_(local_)?01[1-9A-HJ-NP-Za-km-z]{22}$

    - `BetaManagedAgentsBedrockSystemMessageEvent object`

      A mid-conversation system message event. Carries system-role content that is appended to the session as a `role: "system"` turn.

      - `type: "system.message"`

      - `id: string`

        Unique identifier for this event.

        pattern: ^sevt_(local_)?01[1-9A-HJ-NP-Za-km-z]{22}$

      - `content: array of BetaManagedAgentsSystemContentBlock`

        System content blocks. Text-only.

        - `type: "text"`

        - `text: string`

          The text content.

          minLength: 1

      - `sent_by: BetaManagedAgentsCallerIdentity or null`

        The caller that sent this event. Null when no sender was recorded.

      - `processed_at: optional string`

        Timestamp when this system message was processed. Omitted while the event is queued.

        format: date-time

    - `BetaManagedAgentsBedrockUserMCPElicitationResponseEvent object`

      An answer to an `agent.mcp_elicitation`, as the service returns it. The event list holds only the answer that the service applied. The response to your send-events request holds this event for every answer, including one that the service did not apply.

      - `type: "user.mcp_elicitation_response"`

      - `id: string`

        Unique identifier for this event.

        pattern: ^sevt_(local_)?01[1-9A-HJ-NP-Za-km-z]{22}$

      - `mcp_elicitation_id: string`

        The ID of the `agent.mcp_elicitation` event that this event answers.

        pattern: ^sevt_(local_)?01[1-9A-HJ-NP-Za-km-z]{22}$

      - `processed_at: string or null`

        Timestamp when the service applied the answer. Null until then, so it is always null in the response to your send-events request.

        format: date-time

      - `response: BetaManagedAgentsBedrockMCPElicitationResponse`

        The answer. More types can be added: if you read a type that you do not recognize, treat the elicitation as answered.

        - `BetaManagedAgentsBedrockMCPElicitationAccept object`

          Send this in any of three cases: your application has completed the consent (see the parameters of `user.mcp_elicitation_response`), the person has already given the same consent at a different link, or the person needs a new link. The service then repeats the tool call with the same input and does not write a second `agent.mcp_tool_use` event. If the tool has since been removed or disabled, or the `mcp_servers` entry of that name has changed, the service does not make the call, and the tool call ends with an error result. If the first call already changed something, that change can happen twice. `accept` does not show that the consent succeeded: only the MCP server knows that, and it can ask again with a new `agent.mcp_elicitation`.

          - `type: "accept"`

        - `BetaManagedAgentsBedrockMCPElicitationDecline object`

          The person said no. The tool call ends with an error result.

          - `type: "decline"`

        - `BetaManagedAgentsBedrockMCPElicitationCancel object`

          The person left without choosing. The tool call ends with an error result.

          - `type: "cancel"`

      - `sent_by: BetaManagedAgentsCallerIdentity or null`

        The caller that sent this event. Null when no sender was recorded.

      - `session_thread_id: string or null`

        The ID of the child thread that waited for the answer. Null if the primary thread made the call. It can also be null in the response to your send-events request, for an answer that the service did not apply. This event is in the primary thread's stream.

        pattern: ^sthr_(local_)?01[1-9A-HJ-NP-Za-km-z]{22}$
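
Returned event IDs and thread IDs share one pattern and differ only in their prefix. This minimal sketch uses those patterns to tell the two apart. The helper name `id_kind` and its output words are hypothetical.

```bash
# Hypothetical helper: print "event", "thread", or "unknown" for an ID.
id_kind() {
  # Shared suffix of the sevt_ and sthr_ patterns.
  suffix='(local_)?01[1-9A-HJ-NP-Za-km-z]{22}$'
  # LC_ALL=C keeps the character ranges in ASCII order.
  if printf '%s\n' "$1" | LC_ALL=C grep -Eq "^sevt_$suffix"; then
    echo event
  elif printf '%s\n' "$1" | LC_ALL=C grep -Eq "^sthr_$suffix"; then
    echo thread
  else
    echo unknown
  fi
}

id_kind sevt_011CZkZGPp1iBcp4kaQSihUm  # prints "event"
```

`tool_use_id` follows a looser pattern that also allows the `toolu_` prefix, so this check does not apply to it.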

## Example

```bash
# Send one user message, signing the request with AWS Signature Version 4.
curl "https://bedrock.$AWS_REGION.amazonaws.com/anthropic/v1/sessions/$SESSION_ID/events" \
    -H 'Content-Type: application/json' \
    -H 'anthropic-version: 2026-10-21' \
    -H 'anthropic-beta: managed-agents-2026-04-01' \
    --aws-sigv4 "aws:amz:$AWS_REGION:bedrock" \
    --user "$AWS_ACCESS_KEY_ID:$AWS_SECRET_ACCESS_KEY" \
    -H "x-amz-security-token: $AWS_SESSION_TOKEN" \
    -d '{
          "events": [
            {
              "content": [
                {
                  "text": "Summarize claim 2291.",
                  "type": "text"
                }
              ],
              "type": "user.message"
            }
          ]
        }'
```

### Response (200)

```json
{
  "data": [
    {
      "id": "sevt_011CZkZGPp1iBcp4kaQSihUm",
      "content": [
        {
          "text": "Summarize claim 2291.",
          "type": "text"
        }
      ],
      "sent_by": {
        "arn": "arn:aws:iam::111122223333:role/ExampleRole",
        "role_id": "AROAEXAMPLEID",
        "type": "role_actor"
      },
      "type": "user.message",
      "processed_at": "2026-03-15T10:00:00Z"
    }
  ]
}
```
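
To send other event types, the same request can be wrapped in a function that reads the body from standard input. This is a minimal sketch: the helper name `send_events` is hypothetical, and it assumes the security token header is needed only when `AWS_SESSION_TOKEN` is set, as with temporary credentials.

```bash
# Hypothetical helper: POST the JSON body on stdin to a session's events endpoint.
# Usage: send_events session_id < body.json
send_events() {
  session_id=$1
  # Reuse the positional parameters as the list of authentication options.
  set -- --aws-sigv4 "aws:amz:${AWS_REGION}:bedrock" \
    --user "${AWS_ACCESS_KEY_ID}:${AWS_SECRET_ACCESS_KEY}"
  # Assumption: the token header is needed only when a session token is set.
  if [ -n "${AWS_SESSION_TOKEN:-}" ]; then
    set -- "$@" -H "x-amz-security-token: ${AWS_SESSION_TOKEN}"
  fi
  curl -sS "https://bedrock.${AWS_REGION}.amazonaws.com/anthropic/v1/sessions/${session_id}/events" \
    -H 'Content-Type: application/json' \
    -H 'anthropic-version: 2026-10-21' \
    -H 'anthropic-beta: managed-agents-2026-04-01' \
    "$@" \
    --data-binary @-
}
```

For example, `send_events "$SESSION_ID" < body.json` sends a saved body. The function does not retry, because messages the session accepted should not be sent again.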