---
title: Send Events
url: https://platform.claude.com/docs/en/api/beta/sessions/events/send
---

# Send Events

See the [Amazon Bedrock version](/docs/en/api/http/beta/bedrock/sessions/events/send.md) of this page.

**POST** `/v1/sessions/{session_id}/events`

Send events, such as user messages, interrupts, tool confirmations, and tool results, to a session.

## Path parameters

- `session_id: string`

  ID of the session to send events to.

## Headers

- `"anthropic-version": optional string`

  The version of the Claude API you want to use.

  Read more about [versioning and our version history](https://platform.claude.com/docs/en/api/versioning?sdk=http).

- `"anthropic-beta": optional array of AnthropicBeta`

  Although this header is typed as optional, this endpoint is in beta, so requests must include `managed-agents-2026-04-01` in it.

  - `string`

  - `"computer-use-2024-10-22"`

  - `"computer-use-2025-01-24"`

  - `"output-128k-2025-02-19"`

  - `"mcp-client-2025-04-04"`

  - `"mcp-client-2025-11-20"`

  - `"dev-full-thinking-2025-05-14"`

  - `"interleaved-thinking-2025-05-14"`

  - `"code-execution-2025-05-22"`

  - `"context-1m-2025-08-07"`

  - `"context-management-2025-06-27"`

  - `"model-context-window-exceeded-2025-08-26"`

  - `"fast-mode-2026-02-01"`

  - `"output-300k-2026-03-24"`

  - `"user-profiles-2026-03-24"`

  - `"user-profiles-2026-08-18"`

  - `"user-profiles-2026-09-04"`

  - `"advisor-tool-2026-03-01"`

  - `"managed-agents-2026-04-01"`

  - `"dreaming-2026-04-21"`

  - `"thinking-token-count-2026-05-13"`

  - `"server-side-fallback-2026-06-01"`

  - `"server-side-fallback-2026-07-01"`

  - `"fallback-credit-2026-06-01"`

  - `"fallback-credit-2026-07-01"`

  - `"agent-memory-2026-07-22"`

  - `"mid-conversation-tool-changes-2026-07-01"`

  - `"compact-2026-01-12"`

  - `"computer-use-2025-11-24"`

  - `"mcp-tunnels-2026-06-22"`

  - `"structured-outputs-2025-11-13"`

  - `"task-budgets-2026-03-13"`

  - `"thinking-display-updates-2026-08-18"`

  - `"mid-conversation-output-config-2026-07-01"`

  - `"thinking-binding-controls-2026-08-01"`

  - `"mid-conversation-system-clear-at-2026-08-21"`

  - `"compact-2026-09-04"`

  - `"inline-tools-2026-09-15"`

  - `"mcp-client-2026-09-15"`

  - `"ce-plugins-2026-09-01"`

  - `"spend-limit-reads-2026-09-26"`

  - `"telemetry-destinations-2026-08-11"`

  - `"webhooks-2026-10-07"`

  - `"admin-user-sign-out-2026-10-08"`

  - `"message-threads-2026-08-12"`

  - `"analytics-usage-cost-2026-08-24"`

  - `"experimental-claude-tag-2026-10-21"`

  - `"admin-ip-allowlist-2026-10-22"`

  - `"ce-claude-code-managed-settings-2026-10-06"`

  - `"ce-connectors-2026-09-16"`

  - `"ce-project-tags-2026-10-09"`

  - `"efs-2026-10-01"`

  - `"google-managed-data-controls-2026-09-01"`

  - `"mcp-client-2026-11-21"`

  - `"platform-efs-attestation-2026-11-05"`

  - `"resumption-2026-10-08"`

  - `"thinking-display-titles-2026-12-01"`

  - `"user-profiles-billing-2026-10-01"`

- `"anthropic-workspace-id": optional string`

  Optional header to select the Workspace for this request. The value is a Workspace ID (for example, `wrkspc_011CZkZaBF1tNoB5wlCeusgy`).

  Only needed for credentials that can act on more than one Workspace. A credential that belongs to a specific Workspace may omit it; if sent, it must match that Workspace.
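
A minimal sketch of how these headers might be assembled, always sending the beta value and adding the Workspace header only when one is configured. The `request_headers` helper is a hypothetical name; the version value is the one used in this page's examples.

```bash
# Hypothetical helper: prints one request header per line.
request_headers() {
  echo 'Content-Type: application/json'
  echo 'anthropic-version: 2026-10-21'
  # Required while the endpoint is in beta.
  echo 'anthropic-beta: managed-agents-2026-04-01'
  # Only needed for credentials that span Workspaces.
  if [ -n "${ANTHROPIC_WORKSPACE_ID:-}" ]; then
    echo "anthropic-workspace-id: $ANTHROPIC_WORKSPACE_ID"
  fi
}

request_headers
```

The output can be saved with `request_headers > headers.txt` and passed to curl 7.55.0 or later as `-H @headers.txt`. Authentication headers are left out because they differ by platform.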

## Body parameters

- `events: array of BetaManagedAgentsEventParams`

  Events to send to the `session`.

  - `BetaManagedAgentsUserMessageEventParams object`

    Parameters for sending a user message to the session.

    - `type: "user.message"`

    - `content: array of BetaManagedAgentsTextBlock or BetaManagedAgentsImageBlock or BetaManagedAgentsDocumentBlock or BetaManagedAgentsRedactedBlock`

      Array of content blocks for the user message.

      - `BetaManagedAgentsTextBlock object`

        Regular text content.

        - `type: "text"`

        - `text: string`

          The text content.

          minLength: 1

      - `BetaManagedAgentsImageBlock object`

        Image content, specified directly as base64 data or referenced by URL or file ID.

        - `type: "image"`

        - `source: BetaManagedAgentsBase64ImageSource or BetaManagedAgentsURLImageSource or BetaManagedAgentsFileImageSource`

          The source of the image data.

          - `BetaManagedAgentsBase64ImageSource object`

            Base64-encoded image data.

            - `type: "base64"`

            - `data: string`

              Base64-encoded image data.

              minLength: 1

            - `media_type: string`

              MIME type of the image (e.g., "image/png", "image/jpeg", "image/gif", "image/webp").

              minLength: 1

          - `BetaManagedAgentsURLImageSource object`

            Image referenced by URL.

            - `type: "url"`

            - `url: string`

              URL of the image to fetch.

              minLength: 1

          - `BetaManagedAgentsFileImageSource object`

            Image referenced by file ID.

            - `type: "file"`

            - `file_id: string`

              ID of a previously uploaded file.

              minLength: 1

      - `BetaManagedAgentsDocumentBlock object`

        Document content, specified directly as base64 data or plain text, or referenced by URL or file ID.

        - `type: "document"`

        - `source: BetaManagedAgentsBase64DocumentSource or BetaManagedAgentsPlainTextDocumentSource or BetaManagedAgentsURLDocumentSource or BetaManagedAgentsFileDocumentSource`

          The source of the document data.

          - `BetaManagedAgentsBase64DocumentSource object`

            Base64-encoded document data.

            - `type: "base64"`

            - `data: string`

              Base64-encoded document data.

              minLength: 1

            - `media_type: string`

              MIME type of the document (e.g., "application/pdf").

              minLength: 1

          - `BetaManagedAgentsPlainTextDocumentSource object`

            Plain text document content.

            - `type: "text"`

            - `data: string`

              The plain text content.

              minLength: 1

            - `media_type: "text/plain"`

              MIME type of the text content. Must be "text/plain".

          - `BetaManagedAgentsURLDocumentSource object`

            Document referenced by URL.

            - `type: "url"`

            - `url: string`

              URL of the document to fetch.

              minLength: 1

          - `BetaManagedAgentsFileDocumentSource object`

            Document referenced by file ID.

            - `type: "file"`

            - `file_id: string`

              ID of a previously uploaded file.

              minLength: 1

        - `context: optional string or null`

          Additional context about the document for the model.

        - `title: optional string or null`

          The title of the document.

      - `BetaManagedAgentsRedactedBlock object`

        Placeholder for content withheld by Anthropic model policy.

        - `type: "redacted"`

  - `BetaManagedAgentsUserInterruptEventParams object`

    Parameters for sending an interrupt to pause the agent.

    - `type: "user.interrupt"`

    - `session_thread_id: optional string or null`

      If absent, interrupts every non-archived thread in a multiagent session, or only the primary thread in a single-agent session. If present, interrupts only the named thread.

  - `BetaManagedAgentsUserToolConfirmationEventParams object`

    Parameters for confirming or denying a tool execution request.

    - `type: "user.tool_confirmation"`

    - `result: "allow" or "deny"`

      The confirmation result: `allow` or `deny`.

      - `"allow"`

      - `"deny"`

    - `tool_use_id: string`

      The ID of the `agent.tool_use`, `agent.mcp_tool_use`, or `agent.custom_tool_use` event this confirmation answers. That event has `evaluated_permission` set to `ask`; answer it as soon as it arrives. A `session.status_idle` [event's](https://platform.claude.com/docs/en/api/beta/sessions/events/list?sdk=http#beta_managed_agents_session_requires_action.event_ids) `stop_reason.event_ids` field can also list the ID, but that event can arrive much later, or never.

      minLength: 1, maxLength: 128

    - `deny_message: optional string or null`

      Optional message providing context for a `deny` decision. Only allowed when `result` is `deny`.

      maxLength: 10000

  - `BetaManagedAgentsUserCustomToolResultEventParams object`

    Parameters for providing the result of a custom tool execution.

    - `type: "user.custom_tool_result"`

    - `custom_tool_use_id: string`

      The ID of the `agent.custom_tool_use` event this result corresponds to. A `session.status_idle` [event's](https://platform.claude.com/docs/en/api/beta/sessions/events/list?sdk=http#beta_managed_agents_session_requires_action.event_ids) `stop_reason.event_ids` field can also list the ID, but that event can arrive much later, or never.

      minLength: 1, maxLength: 128

    - `content: optional array of BetaManagedAgentsTextBlock or BetaManagedAgentsImageBlock or BetaManagedAgentsDocumentBlock or BetaManagedAgentsSearchResultBlock`

      The result content returned by the tool.

      - `BetaManagedAgentsTextBlock object`

        Regular text content.

      - `BetaManagedAgentsImageBlock object`

        Image content, specified directly as base64 data or referenced by URL or file ID.

      - `BetaManagedAgentsDocumentBlock object`

        Document content, specified directly as base64 data or plain text, or referenced by URL or file ID.

      - `BetaManagedAgentsSearchResultBlock object`

        A block containing a web search result.

        - `type: "search_result"`

        - `citations: BetaManagedAgentsSearchResultCitations`

          Citation settings for this search result.

          - `enabled: boolean`

            Whether citations are enabled for this search result.

        - `content: array of BetaManagedAgentsSearchResultContent`

          Array of text content blocks from the search result.

          - `type: "text"`

          - `text: string`

            The text content.

            minLength: 1

        - `source: string`

          The URL source of the search result.

          minLength: 1

        - `title: string`

          The title of the search result.

          minLength: 1

    - `is_error: optional boolean or null`

      Whether the tool execution resulted in an error.

  - `BetaManagedAgentsUserDefineOutcomeEventParams object`

    Parameters for defining an outcome the agent should work toward. The agent begins work on receipt.

    - `type: "user.define_outcome"`

    - `description: string`

      What the agent should produce. This is the task specification.

    - `rubric: BetaManagedAgentsFileRubricParams or BetaManagedAgentsTextRubricParams`

      How to grade the outcome, given as inline text or a file reference.

      - `BetaManagedAgentsFileRubricParams object`

        Rubric referenced by a file uploaded via the Files API.

        - `type: "file"`

        - `file_id: string`

          ID of the rubric file.

      - `BetaManagedAgentsTextRubricParams object`

        Rubric content provided inline as text.

        - `type: "text"`

        - `content: string`

          Rubric content as plain text or Markdown; the grader treats it as freeform text. Maximum 262144 characters.

          maxLength: 262144

    - `max_iterations: optional number or null`

      Maximum number of evaluate-then-revise cycles before giving up. Default 3, max 20.

      format: int32

  - `BetaManagedAgentsUserToolResultEventParams object`

    Parameters for providing the result of an agent-toolset tool execution. Only valid on `self_hosted` environments, where sandbox-routed tools are executed by the client rather than the server.

    - `type: "user.tool_result"`

    - `tool_use_id: string`

      The ID of the `agent.tool_use` event this result corresponds to, which can be found in the last `session.status_idle` [event's](https://platform.claude.com/docs/en/api/beta/sessions/events/list?sdk=http#beta_managed_agents_session_requires_action.event_ids) `stop_reason.event_ids` field. If the session has `async_tools` enabled, it may never enter the idle state, so watch for `agent.tool_use` events rather than session status. Run a call only if its `evaluated_permission` is `allow`, or after a `user.tool_confirmation` allows it.

      minLength: 1, maxLength: 128

    - `content: optional array of BetaManagedAgentsTextBlock or BetaManagedAgentsImageBlock or BetaManagedAgentsDocumentBlock or BetaManagedAgentsSearchResultBlock`

      The result content returned by the tool.

      - `BetaManagedAgentsTextBlock object`

        Regular text content.

      - `BetaManagedAgentsImageBlock object`

        Image content, specified directly as base64 data or referenced by URL or file ID.

      - `BetaManagedAgentsDocumentBlock object`

        Document content, specified directly as base64 data or plain text, or referenced by URL or file ID.

      - `BetaManagedAgentsSearchResultBlock object`

        A block containing a web search result.

    - `is_error: optional boolean or null`

      Whether the tool execution resulted in an error.

  - `BetaManagedAgentsSystemMessageEventParams object`

    Parameters for adding privileged context that applies to the accompanying turn and all subsequent turns. The content is appended to the session's system context as a `role: "system"` turn rather than replacing the top-level system prompt. A request may include at most one; it must be the final event and must immediately follow the `user.message`, `user.tool_result`, or `user.custom_tool_result` it accompanies. Only supported on models that accept mid-conversation system messages.

    - `type: "system.message"`

    - `content: array of BetaManagedAgentsSystemContentBlock`

      System content blocks to append. Text-only.

      - `type: "text"`

      - `text: string`

        The text content.

        minLength: 1
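
A `user.message` can mix content block types in one `content` array. The sketch below combines a text block, a URL-sourced image, and a file-sourced document. The `user_message_body` helper, the image URL, the file ID, and the message text are hypothetical.

```bash
# Hypothetical helper. Arguments: image URL, ID of a previously uploaded file.
# Arguments are interpolated as-is, so they are assumed to need no JSON escaping.
user_message_body() {
  cat <<EOF
{
  "events": [
    {
      "type": "user.message",
      "content": [
        {"type": "text", "text": "Does the photo match the invoice?"},
        {"type": "image", "source": {"type": "url", "url": "$1"}},
        {"type": "document", "title": "Invoice", "source": {"type": "file", "file_id": "$2"}}
      ]
    }
  ]
}
EOF
}

# Placeholder values.
user_message_body 'https://example.com/photo.png' 'example-file-id'
```

The printed body can be piped into any of this page's curl commands by replacing the inline `-d` argument with `-d @-`.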
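
The scope of a `user.interrupt` depends on whether `session_thread_id` is present. A minimal sketch of both request bodies, using a hypothetical `interrupt_body` helper and a placeholder thread ID:

```bash
# Hypothetical helper. Optional argument: the thread ID to interrupt.
interrupt_body() {
  if [ -n "${1:-}" ]; then
    # Interrupts only the named thread.
    printf '{"events":[{"type":"user.interrupt","session_thread_id":"%s"}]}\n' "$1"
  else
    # Interrupts every non-archived thread (or the primary thread of a single-agent session).
    printf '{"events":[{"type":"user.interrupt"}]}\n'
  fi
}

interrupt_body
interrupt_body 'example-thread-id'  # placeholder ID
```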
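
For `user.tool_confirmation`, a client can check the `deny_message` rule before sending. This sketch rejects a message paired with `allow`. The `confirmation_body` helper, the event ID, and the denial text are hypothetical.

```bash
# Hypothetical helper. Arguments: tool_use_id, allow|deny, optional deny_message.
# The message is interpolated as-is, so it is assumed to need no JSON escaping.
confirmation_body() {
  extra=''
  case "$2" in
    allow)
      if [ -n "${3:-}" ]; then
        echo 'deny_message is only allowed when result is deny' >&2
        return 1
      fi
      ;;
    deny)
      # deny_message is optional; add it only when provided.
      if [ -n "${3:-}" ]; then
        extra=$(printf ',"deny_message":"%s"' "$3")
      fi
      ;;
    *)
      echo 'result must be allow or deny' >&2
      return 1
      ;;
  esac
  printf '{"events":[{"type":"user.tool_confirmation","tool_use_id":"%s","result":"%s"%s}]}\n' \
    "$1" "$2" "$extra"
}

# Placeholder event ID.
confirmation_body 'sevt_EXAMPLE' deny 'Use the staging database instead.'
```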
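
The two tool-result events share their `content` and `is_error` fields but name the ID field differently. One way to pick the right shape from the agent event being answered is sketched here; the `tool_result_body` helper, the event ID, and the result text are hypothetical.

```bash
# Hypothetical helper. Arguments: agent event type, event ID, result text, optional is_error.
# The result text is interpolated as-is, so it is assumed to need no JSON escaping.
tool_result_body() {
  case "$1" in
    agent.custom_tool_use)
      event_type=user.custom_tool_result
      id_field=custom_tool_use_id
      ;;
    agent.tool_use)
      # Only valid on self_hosted environments.
      event_type=user.tool_result
      id_field=tool_use_id
      ;;
    *)
      echo "unsupported event type: $1" >&2
      return 1
      ;;
  esac
  printf '{"events":[{"type":"%s","%s":"%s","content":[{"type":"text","text":"%s"}],"is_error":%s}]}\n' \
    "$event_type" "$id_field" "$2" "$3" "${4:-false}"
}

# Placeholder event ID and result.
tool_result_body agent.custom_tool_use 'sevt_EXAMPLE' 'Order 1234 has shipped.'
```

The helper only formats the result; checking `evaluated_permission` before running the call is left to the caller.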
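
A sketch of a `user.define_outcome` body with an inline text rubric. The `outcome_body` helper, the task description, and the rubric are hypothetical.

```bash
# Hypothetical helper. Optional argument: max_iterations (documented default: 3).
outcome_body() {
  iterations=${1:-3}
  # The upper bound of 20 is documented.
  if [ "$iterations" -gt 20 ]; then
    echo 'max_iterations must be at most 20' >&2
    return 1
  fi
  cat <<EOF
{
  "events": [
    {
      "type": "user.define_outcome",
      "description": "Write a status summary of all open orders.",
      "rubric": {"type": "text", "content": "- Covers every open order\n- Under 200 words"},
      "max_iterations": $iterations
    }
  ]
}
EOF
}

outcome_body 5
```

To use an uploaded rubric instead, `rubric` would take the form `{"type": "file", "file_id": "..."}`.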
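
The placement rules for `system.message` can be checked client-side from the sequence of event types alone. This is a sketch of those rules as stated in the schema, not the server's validation logic; `check_event_order` is a hypothetical name.

```bash
# Hypothetical helper: succeeds when the event types satisfy the system.message rules.
check_event_order() {
  prev=''
  seen_system=0
  for event_type in "$@"; do
    # Any event after a system.message (including a second one) breaks the "final event" rule.
    [ "$seen_system" -eq 0 ] || return 1
    if [ "$event_type" = system.message ]; then
      # It must directly follow one of the three event types it can accompany.
      case "$prev" in
        user.message|user.tool_result|user.custom_tool_result) seen_system=1 ;;
        *) return 1 ;;
      esac
    fi
    prev=$event_type
  done
  return 0
}

check_event_order user.message system.message && echo valid     # prints "valid"
check_event_order system.message user.message || echo invalid   # prints "invalid"
```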

## Returns

- `BetaManagedAgentsSendSessionEvents object`

  Events that were successfully sent to the session.

  - `data: optional array of BetaManagedAgentsUserMessageEvent or BetaManagedAgentsUserInterruptEvent or BetaManagedAgentsUserToolConfirmationEvent or 4 more`

    The events that were sent.

    - `BetaManagedAgentsUserMessageEvent object`

      A user message event in the session conversation.

      - `type: "user.message"`

      - `id: string`

        Unique identifier for this event.

      - `content: array of BetaManagedAgentsTextBlock or BetaManagedAgentsImageBlock or BetaManagedAgentsDocumentBlock or BetaManagedAgentsRedactedBlock`

        Array of content blocks comprising the user message.

        - `BetaManagedAgentsTextBlock object`

          Regular text content.

          - `type: "text"`

          - `text: string`

            The text content.

            minLength: 1

        - `BetaManagedAgentsImageBlock object`

          Image content, specified directly as base64 data or referenced by URL or file ID.

          - `type: "image"`

          - `source: BetaManagedAgentsBase64ImageSource or BetaManagedAgentsURLImageSource or BetaManagedAgentsFileImageSource`

            The source of the image data.

            - `BetaManagedAgentsBase64ImageSource object`

              Base64-encoded image data.

              - `type: "base64"`

              - `data: string`

                Base64-encoded image data.

                minLength: 1

              - `media_type: string`

                MIME type of the image (e.g., "image/png", "image/jpeg", "image/gif", "image/webp").

                minLength: 1

            - `BetaManagedAgentsURLImageSource object`

              Image referenced by URL.

              - `type: "url"`

              - `url: string`

                URL of the image to fetch.

                minLength: 1

            - `BetaManagedAgentsFileImageSource object`

              Image referenced by file ID.

              - `type: "file"`

              - `file_id: string`

                ID of a previously uploaded file.

                minLength: 1

        - `BetaManagedAgentsDocumentBlock object`

          Document content, specified directly as base64 data or plain text, or referenced by URL or file ID.

          - `type: "document"`

          - `source: BetaManagedAgentsBase64DocumentSource or BetaManagedAgentsPlainTextDocumentSource or BetaManagedAgentsURLDocumentSource or BetaManagedAgentsFileDocumentSource`

            The source of the document data.

            - `BetaManagedAgentsBase64DocumentSource object`

              Base64-encoded document data.

              - `type: "base64"`

              - `data: string`

                Base64-encoded document data.

                minLength: 1

              - `media_type: string`

                MIME type of the document (e.g., "application/pdf").

                minLength: 1

            - `BetaManagedAgentsPlainTextDocumentSource object`

              Plain text document content.

              - `type: "text"`

              - `data: string`

                The plain text content.

                minLength: 1

              - `media_type: "text/plain"`

                MIME type of the text content. Must be "text/plain".

            - `BetaManagedAgentsURLDocumentSource object`

              Document referenced by URL.

              - `type: "url"`

              - `url: string`

                URL of the document to fetch.

                minLength: 1

            - `BetaManagedAgentsFileDocumentSource object`

              Document referenced by file ID.

              - `type: "file"`

              - `file_id: string`

                ID of a previously uploaded file.

                minLength: 1

          - `context: optional string or null`

            Additional context about the document for the model.

          - `title: optional string or null`

            The title of the document.

        - `BetaManagedAgentsRedactedBlock object`

          Placeholder for content withheld by Anthropic model policy.

          - `type: "redacted"`

      - `processed_at: optional string or null`

        Timestamp when the agent finished processing this message.

        format: date-time

    - `BetaManagedAgentsUserInterruptEvent object`

      An interrupt event that pauses agent execution and returns control to the user.

      - `type: "user.interrupt"`

      - `id: string`

        Unique identifier for this event.

      - `processed_at: optional string or null`

        Timestamp when the interrupt was processed.

        format: date-time

      - `session_thread_id: optional string or null`

        If absent, interrupts every non-archived thread in a multiagent session, or only the primary thread in a single-agent session. If present, interrupts only the named thread.

    - `BetaManagedAgentsUserToolConfirmationEvent object`

      A tool confirmation event that approves or denies a pending tool execution.

      - `type: "user.tool_confirmation"`

      - `id: string`

        Unique identifier for this event.

      - `result: "allow" or "deny"`

        The confirmation result: `allow` or `deny`.

        - `"allow"`

        - `"deny"`

      - `tool_use_id: string`

        The ID of the `agent.tool_use`, `agent.mcp_tool_use`, or `agent.custom_tool_use` event this confirmation answers. That event has `evaluated_permission` set to `ask`. A `session.status_idle` [event's](https://platform.claude.com/docs/en/api/beta/sessions/events/list?sdk=http#beta_managed_agents_session_requires_action.event_ids) `stop_reason.event_ids` field can also list the ID, but that event can arrive much later, or never.

      - `deny_message: optional string or null`

        Optional message providing context for a `deny` decision. Only allowed when `result` is `deny`.

        maxLength: 10000

      - `processed_at: optional string or null`

        Timestamp when the confirmation was processed.

        format: date-time

      - `session_thread_id: optional string or null`

        Set by the server to the subagent thread this confirmation was routed to. Omitted when it was routed to the primary thread.

    - `BetaManagedAgentsUserCustomToolResultEvent object`

      Event sent by the client providing the result of a custom tool execution.

      - `type: "user.custom_tool_result"`

      - `id: string`

        Unique identifier for this event.

      - `custom_tool_use_id: string`

        The ID of the `agent.custom_tool_use` event this result corresponds to. A `session.status_idle` [event's](https://platform.claude.com/docs/en/api/beta/sessions/events/list?sdk=http#beta_managed_agents_session_requires_action.event_ids) `stop_reason.event_ids` field can also list the ID, but that event can arrive much later, or never.

      - `content: optional array of BetaManagedAgentsTextBlock or BetaManagedAgentsImageBlock or BetaManagedAgentsDocumentBlock or BetaManagedAgentsSearchResultBlock`

        The result content returned by the tool.

        - `BetaManagedAgentsTextBlock object`

          Regular text content.

        - `BetaManagedAgentsImageBlock object`

          Image content, specified directly as base64 data or referenced by URL or file ID.

        - `BetaManagedAgentsDocumentBlock object`

          Document content, specified directly as base64 data or plain text, or referenced by URL or file ID.

        - `BetaManagedAgentsSearchResultBlock object`

          A block containing a web search result.

          - `type: "search_result"`

          - `citations: BetaManagedAgentsSearchResultCitations`

            Citation settings for this search result.

            - `enabled: boolean`

              Whether citations are enabled for this search result.

          - `content: array of BetaManagedAgentsSearchResultContent`

            Array of text content blocks from the search result.

            - `type: "text"`

            - `text: string`

              The text content.

              minLength: 1

          - `source: string`

            The URL source of the search result.

            minLength: 1

          - `title: string`

            The title of the search result.

            minLength: 1

      - `is_error: optional boolean or null`

        Whether the tool execution resulted in an error.

      - `processed_at: optional string or null`

        Timestamp when this result was processed.

        format: date-time

      - `session_thread_id: optional string or null`

        Set by the server to the subagent thread this result was routed to. Omitted when it was routed to the primary thread.

    - `BetaManagedAgentsUserDefineOutcomeEvent object`

      Echo of a `user.define_outcome` input event. Carries the server-generated `outcome_id` that subsequent `span.outcome_evaluation_*` events reference.

      - `type: "user.define_outcome"`

      - `id: string`

        Unique identifier for this event.

      - `description: string`

        What the agent should produce. Copied from the input event.

      - `max_iterations: number or null`

        Maximum number of evaluate-then-revise cycles before giving up. Default 3, max 20.

        format: int32

      - `outcome_id: string`

        Server-generated `outc_` ID for this outcome. Referenced by `span.outcome_evaluation_*` events and the session's `outcome_evaluations` list.

      - `processed_at: string`

        Timestamp when the outcome was accepted.

        format: date-time

      - `rubric: BetaManagedAgentsFileRubric or BetaManagedAgentsTextRubric`

        How to grade the outcome. File rubrics are currently resolved to their text content; clients should handle both variants.

        - `BetaManagedAgentsFileRubric object`

          Rubric referenced by a file uploaded via the Files API.

          - `type: "file"`

          - `file_id: string`

            ID of the rubric file.

        - `BetaManagedAgentsTextRubric object`

          Rubric content provided inline as text.

          - `type: "text"`

          - `content: string`

            Rubric content as plain text or Markdown; the grader treats it as freeform text.

    - `BetaManagedAgentsUserToolResultEvent object`

      Event sent by the client providing the result of an agent-toolset tool execution. Only valid on `self_hosted` environments, where sandbox-routed tools are executed by the client rather than the server.

      - `type: "user.tool_result"`

      - `id: string`

        Unique identifier for this event.

      - `tool_use_id: string`

        The ID of the `agent.tool_use` event this result corresponds to, which can be found in the last `session.status_idle` [event's](https://platform.claude.com/docs/en/api/beta/sessions/events/list?sdk=http#beta_managed_agents_session_requires_action.event_ids) `stop_reason.event_ids` field. If the session has `async_tools` enabled, it may never enter the idle state, so watch for `agent.tool_use` events rather than session status. Run a call only if its `evaluated_permission` is `allow`, or after a `user.tool_confirmation` allows it.

      - `content: optional array of BetaManagedAgentsTextBlock or BetaManagedAgentsImageBlock or BetaManagedAgentsDocumentBlock or BetaManagedAgentsSearchResultBlock`

        The result content returned by the tool.

        - `BetaManagedAgentsTextBlock object`

          Regular text content.

        - `BetaManagedAgentsImageBlock object`

          Image content, specified directly as base64 data or referenced by URL or file ID.

        - `BetaManagedAgentsDocumentBlock object`

          Document content, specified directly as base64 data or plain text, or referenced by URL or file ID.

        - `BetaManagedAgentsSearchResultBlock object`

          A block containing a web search result.

      - `is_error: optional boolean or null`

        Whether the tool execution resulted in an error.

      - `processed_at: optional string or null`

        Timestamp when this result was processed.

        format: date-time

      - `session_thread_id: optional string or null`

        Set by the server to the subagent thread this result was routed to. Omitted when it was routed to the primary thread.

    - `BetaManagedAgentsSystemMessageEvent object`

      A mid-conversation system message event. Carries system-role content that is appended to the session as a `role: "system"` turn.

      - `type: "system.message"`

      - `id: string`

        Unique identifier for this event.

      - `content: array of BetaManagedAgentsSystemContentBlock`

        System content blocks. Text-only.

        - `type: "text"`

        - `text: string`

          The text content.

          minLength: 1

      - `processed_at: optional string or null`

        Timestamp when this system message was processed.

        format: date-time
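
After sending `user.define_outcome`, a client typically keeps the returned `outcome_id` so it can match later `span.outcome_evaluation_*` events. A minimal sketch, assuming a response with a single outcome; the sample JSON is hand-built from the schema with placeholder values, not captured output.

```bash
# Hypothetical response built from the schema; all values are placeholders.
response='{"data":[{"type":"user.define_outcome","id":"sevt_EXAMPLE","description":"Summarize open orders.","max_iterations":3,"outcome_id":"outc_EXAMPLE","processed_at":"2026-03-15T10:00:00Z","rubric":{"type":"text","content":"Covers every open order."}}]}'

# Capture the string value that follows the "outcome_id" key.
outcome_id=$(printf '%s\n' "$response" | sed -n 's/.*"outcome_id": *"\([^"]*\)".*/\1/p')

echo "$outcome_id"  # prints "outc_EXAMPLE"
```

The `sed` pattern keeps the sketch dependency-free; a JSON parser such as `jq` is more robust for responses that contain several events.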

## Example

```bash
# Send a single user.message event to the session identified by $SESSION_ID.
curl "https://api.anthropic.com/v1/sessions/$SESSION_ID/events" \
    -H 'Content-Type: application/json' \
    -H 'anthropic-version: 2026-10-21' \
    -H 'anthropic-beta: managed-agents-2026-04-01' \
    -H "Authorization: Bearer $ANTHROPIC_API_KEY" \
    -d '{
          "events": [
            {
              "content": [
                {
                  "text": "Where is my order #1234?",
                  "type": "text"
                }
              ],
              "type": "user.message"
            }
          ]
        }'
```
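
The same request can be wrapped so that any event body is read from standard input and HTTP errors produce a non-zero exit status. This is a sketch: `send_events` is a hypothetical name, and `--fail-with-body` assumes curl 7.76.0 or later.

```bash
# Hypothetical wrapper: POSTs the JSON body read from stdin to the session's events endpoint.
# --fail-with-body exits non-zero on HTTP 400 or above while still printing the response body.
send_events() {
  curl --silent --show-error --fail-with-body \
    "https://api.anthropic.com/v1/sessions/$SESSION_ID/events" \
    -H 'Content-Type: application/json' \
    -H 'anthropic-version: 2026-10-21' \
    -H 'anthropic-beta: managed-agents-2026-04-01' \
    -H "Authorization: Bearer $ANTHROPIC_API_KEY" \
    -d @-
}
```

For example, `echo '{"events":[{"type":"user.interrupt"}]}' | send_events` sends an interrupt to the session.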

### Response (200)

```json
{
  "data": [
    {
      "id": "sevt_011CZkZGPp1iBcp4kaQSihUm",
      "content": [
        {
          "text": "Where is my order #1234?",
          "type": "text"
        }
      ],
      "type": "user.message",
      "processed_at": "2026-03-15T10:00:00Z"
    }
  ]
}
```

## Example (Claude Platform on AWS)

```bash
# Signs the request with AWS SigV4 (--aws-sigv4 requires curl 7.75.0 or later).
curl "https://aws-external-anthropic.$AWS_REGION.api.aws/v1/sessions/$SESSION_ID/events" \
    -H 'Content-Type: application/json' \
    -H 'anthropic-version: 2026-10-21' \
    -H 'anthropic-beta: managed-agents-2026-04-01' \
    --aws-sigv4 "aws:amz:$AWS_REGION:aws-external-anthropic" \
    --user "$AWS_ACCESS_KEY_ID:$AWS_SECRET_ACCESS_KEY" \
    -H "x-amz-security-token: $AWS_SESSION_TOKEN" \
    -H "anthropic-workspace-id: $ANTHROPIC_AWS_WORKSPACE_ID" \
    -d '{
          "events": [
            {
              "content": [
                {
                  "text": "Where is my order #1234?",
                  "type": "text"
                }
              ],
              "type": "user.message"
            }
          ]
        }'
```

## Example (Google Cloud, Anthropic managed)

```bash
# Authenticates with an access token from Application Default Credentials.
curl "https://claude.googleapis.com/v1/projects/$ANTHROPIC_GOOGLE_CLOUD_PROJECT/locations/global/workspaces/$ANTHROPIC_GOOGLE_CLOUD_WORKSPACE_ID/invoke/v1/sessions/$SESSION_ID/events" \
    -H 'Content-Type: application/json' \
    -H 'anthropic-version: 2026-10-21' \
    -H 'anthropic-beta: managed-agents-2026-04-01' \
    -H "Authorization: Bearer $(gcloud auth application-default print-access-token)" \
    -d '{
          "events": [
            {
              "content": [
                {
                  "text": "Where is my order #1234?",
                  "type": "text"
                }
              ],
              "type": "user.message"
            }
          ]
        }'
```