---
title: Service Accounts
url: https://platform.claude.com/docs/en/api/beta/organization/service_accounts
---

# Service Accounts

## Create Service Account

**POST** `/v1/organizations/service_accounts`

**Requires an OAuth access token with the `org:admin` scope**, from `ant auth login --scope org:admin` or a workload identity federation (WIF) rule; Admin API keys are not accepted. See [Manage WIF with the Admin API](https://platform.claude.com/docs/en/manage-claude/wif-admin-api?sdk=http).

Create a service account.

A service account is a named workload identity that federation rules
target. `organization_role` is `developer` (default) or `admin`. A token
with `org:admin` scope can do only what the service account's roles allow.
To create an `admin`-role service account, you may need an interactive
credential (a user OAuth token or a Console session). See
[Permissions and constraints](https://platform.claude.com/docs/en/manage-claude/wif-admin-api?sdk=http#permissions-and-constraints).

### Headers

- `"anthropic-version": optional string`

  The version of the Claude API you want to use.

  For details on versioning and the version history, see the [versioning documentation](https://platform.claude.com/docs/en/api/versioning?sdk=http).

- `"anthropic-beta": optional array of AnthropicBeta`

  Optional header to specify the beta version(s) you want to use.

  - `string`

  - `"computer-use-2024-10-22"`

  - `"computer-use-2025-01-24"`

  - `"output-128k-2025-02-19"`

  - `"mcp-client-2025-04-04"`

  - `"mcp-client-2025-11-20"`

  - `"dev-full-thinking-2025-05-14"`

  - `"interleaved-thinking-2025-05-14"`

  - `"code-execution-2025-05-22"`

  - `"context-1m-2025-08-07"`

  - `"context-management-2025-06-27"`

  - `"model-context-window-exceeded-2025-08-26"`

  - `"fast-mode-2026-02-01"`

  - `"output-300k-2026-03-24"`

  - `"user-profiles-2026-03-24"`

  - `"user-profiles-2026-08-18"`

  - `"user-profiles-2026-09-04"`

  - `"advisor-tool-2026-03-01"`

  - `"managed-agents-2026-04-01"`

  - `"dreaming-2026-04-21"`

  - `"thinking-token-count-2026-05-13"`

  - `"server-side-fallback-2026-06-01"`

  - `"server-side-fallback-2026-07-01"`

  - `"fallback-credit-2026-06-01"`

  - `"fallback-credit-2026-07-01"`

  - `"agent-memory-2026-07-22"`

  - `"mid-conversation-tool-changes-2026-07-01"`

  - `"compact-2026-01-12"`

  - `"computer-use-2025-11-24"`

  - `"mcp-tunnels-2026-06-22"`

  - `"structured-outputs-2025-11-13"`

  - `"task-budgets-2026-03-13"`

  - `"thinking-display-updates-2026-08-18"`

  - `"mid-conversation-output-config-2026-07-01"`

  - `"thinking-binding-controls-2026-08-01"`

  - `"mid-conversation-system-clear-at-2026-08-21"`

  - `"compact-2026-09-04"`

  - `"inline-tools-2026-09-15"`

  - `"mcp-client-2026-09-15"`

  - `"ce-plugins-2026-09-01"`

  - `"spend-limit-reads-2026-09-26"`

  - `"telemetry-destinations-2026-08-11"`

  - `"webhooks-2026-10-07"`

  - `"admin-user-sign-out-2026-10-08"`

  - `"message-threads-2026-08-12"`

  - `"analytics-usage-cost-2026-08-24"`

  - `"experimental-claude-tag-2026-10-21"`

  - `"admin-ip-allowlist-2026-10-22"`

  - `"ce-claude-code-managed-settings-2026-10-06"`

  - `"ce-connectors-2026-09-16"`

  - `"ce-project-tags-2026-10-09"`

  - `"efs-2026-10-01"`

  - `"google-managed-data-controls-2026-09-01"`

  - `"mcp-client-2026-11-21"`

  - `"platform-efs-attestation-2026-11-05"`

  - `"resumption-2026-10-08"`

  - `"thinking-display-titles-2026-12-01"`

  - `"user-profiles-billing-2026-10-01"`
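
Because `anthropic-beta` is typed as an array, a request can opt in to more than one beta. The following is a minimal sketch of building the header line, assuming multiple values are sent comma-separated in a single header. The `beta_header` helper is hypothetical, and the two beta names are picked from the list only for illustration, not because this endpoint requires them.

```bash
# Hypothetical helper: join beta names into one anthropic-beta header line.
# Assumption: multiple values are comma-separated in a single header.
beta_header() {
  local IFS=,                          # "$*" joins arguments with the first character of IFS
  printf 'anthropic-beta: %s\n' "$*"
}

beta_header webhooks-2026-10-07 efs-2026-10-01
# prints: anthropic-beta: webhooks-2026-10-07,efs-2026-10-01
```

The result can be passed to curl as `-H "$(beta_header ...)"`.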

### Body parameters

- `name: string`

  Slug identifier (lowercase letters, digits, and hyphens). Must be unique within the organization; a duplicate name returns 409.

  minLength: 1, maxLength: 255

- `description: optional string or null`

  Optional free-text description.

  maxLength: 2000

- `organization_role: optional "admin" or "developer"`

  Org-level role. Defaults to `developer`.

  - `"admin"`

  - `"developer"`
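
The `name` and `organization_role` constraints can be checked locally before sending a request. This is a minimal sketch that enforces only the documented rules (character set, 1 to 255 characters, two allowed roles); the server may apply further checks. The `valid_name` and `create_body` helpers are hypothetical.

```bash
# Hypothetical helper: succeed if $1 is 1-255 lowercase letters, digits, or hyphens.
# The characters are listed explicitly so the match does not depend on the locale.
valid_name() {
  case $1 in
    '' | *[!abcdefghijklmnopqrstuvwxyz0123456789-]*) return 1 ;;
  esac
  [ "${#1}" -le 255 ]
}

# Hypothetical helper: print a JSON request body for name $1 and optional role $2.
create_body() {
  local name="$1" role="${2:-developer}"   # developer is the documented default
  valid_name "$name" || { echo "invalid name: $name" >&2; return 1; }
  case $role in
    admin | developer) ;;
    *) echo "invalid role: $role" >&2; return 1 ;;
  esac
  # Both values are validated, so they need no JSON escaping.
  printf '{"name": "%s", "organization_role": "%s"}\n' "$name" "$role"
}

create_body ci-deploy-bot
# prints: {"name": "ci-deploy-bot", "organization_role": "developer"}
```

Uniqueness cannot be checked locally, so a valid name can still return 409.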

### Returns

- `BetaServiceAccount object`

  Named non-human identity within the caller's organization.

  A service account is a pure identity: a name within an organization.
  Authorization is defined on the resources that reference it (federation rules).

  - `type: "service_account"`

    default: service_account

  - `id: string`

    Tagged ID of the service account.

  - `archived_at: string or null`

    When this service account was archived, or `null` if it is not archived.

    format: date-time

  - `archived_by_actor_id: string or null`

    Tagged ID (`user_`/`svac_`) of the actor that archived this service account.

  - `created_at: string`

    When this service account was created.

    format: date-time

  - `created_by_actor_id: string or null`

    Tagged ID (`user_`/`svac_`) of the actor that created this service account.

  - `description: string or null`

    Optional free-text description.

  - `name: string`

    Admin-chosen slug identifier.

  - `organization_role: "admin" or "developer"`

    Org-level role. A token with `org:admin` scope can do only what the service account's roles allow. Rules granting `org:admin` are managed in the Console.

    - `"admin"`

    - `"developer"`

  - `updated_at: string`

    When this service account was last updated.

    format: date-time

  - `updated_by_actor_id: string or null`

    Tagged ID (`user_`/`svac_`) of the actor that last updated this service account.

### Errors

Any method can also return the general [HTTP errors](https://platform.claude.com/docs/en/api/errors?sdk=http).

Each code below is the value of `error.details.error_code` in the response body.

- `sandbox_egress_restricted` (HTTP status 403)

  The request came from a Claude sandbox with restricted network access, which is not allowed to make this request. Send it from outside the sandbox, or from a sandbox with unrestricted network access.
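
A caller usually needs both the HTTP status and `error.details.error_code` to decide what to do next. The sketch below separates a duplicate name (409) from other failures. The `create_service_account` function, its return codes, and the `ACCESS_TOKEN` variable (an OAuth access token with the `org:admin` scope) are hypothetical, and the `sed` extraction is a simple stand-in for a JSON parser.

```bash
# Hypothetical helper: create a service account named $1 (assumed to be a valid slug).
# Returns 0 on success, 2 on a duplicate name, and 1 on any other failure.
# ACCESS_TOKEN is a placeholder for an OAuth access token with the org:admin scope.
create_service_account() {
  local response http_status body code
  # -w appends the status code on its own line after the response body.
  response=$(curl -sS -w '\n%{http_code}' \
    https://api.anthropic.com/v1/organizations/service_accounts \
    -H 'Content-Type: application/json' \
    -H 'anthropic-version: 2026-10-21' \
    -H "Authorization: Bearer $ACCESS_TOKEN" \
    -d "{\"name\": \"$1\"}") || return 1
  http_status=$(printf '%s\n' "$response" | tail -n 1)
  body=$(printf '%s\n' "$response" | sed '$d')   # everything except the status line
  case $http_status in
    200) printf '%s\n' "$body" ;;
    409) echo "name already in use: $1" >&2; return 2 ;;
    *)
      # Extract error_code if the body contains one.
      code=$(printf '%s\n' "$body" | sed -n 's/.*"error_code": *"\([^"]*\)".*/\1/p')
      echo "HTTP $http_status: ${code:-no error_code}" >&2
      return 1
      ;;
  esac
}
```

A distinct return code for 409 lets a provisioning script treat an existing name differently from a permissions or sandbox error.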

### Example

```bash
curl https://api.anthropic.com/v1/organizations/service_accounts \
    -H 'Content-Type: application/json' \
    -H 'anthropic-version: 2026-10-21' \
    -H "Authorization: Bearer $ANTHROPIC_API_KEY" \
    -d '{
          "name": "ci-deploy-bot"
        }'
```

#### Response (200)

```json
{
  "id": "svac_01SDCCSbTxrXDpWc1phhtcfK",
  "archived_at": "2019-12-27T18:11:19.117Z",
  "archived_by_actor_id": "archived_by_actor_id",
  "created_at": "2024-10-30T23:58:27.427722Z",
  "created_by_actor_id": "created_by_actor_id",
  "description": "description",
  "name": "ci-deploy-bot",
  "organization_role": "admin",
  "type": "service_account",
  "updated_at": "2024-10-30T23:58:27.427722Z",
  "updated_by_actor_id": "updated_by_actor_id"
}
```

## List Service Accounts

**GET** `/v1/organizations/service_accounts`

**Requires an OAuth access token with the `org:admin` scope**, from `ant auth login --scope org:admin` or a workload identity federation rule; Admin API keys are not accepted. See [Manage WIF with the Admin API](https://platform.claude.com/docs/en/manage-claude/wif-admin-api?sdk=http).

List service accounts in the caller's organization.

Results are ordered by creation time, newest first. To paginate, set `limit`
and pass each response's `next_page` cursor as the `page` parameter of the
next request. Set `include_archived=true` to include archived service accounts.

### Query parameters

- `include_archived: optional boolean`

  Include archived service accounts. Defaults to `false`.

  default: false

- `limit: optional number`

  Number of results per page.

  default: 20, minimum: 1, maximum: 100

- `page: optional string`

  Opaque cursor from a previous response's `next_page`.
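
These parameters combine into a cursor loop: request a page, then repeat with `page` set to `next_page` until the cursor is `null`. The following is a minimal sketch that prints every service account ID, including archived ones. The `list_service_account_ids` function and the `ACCESS_TOKEN` variable (an OAuth access token with the `org:admin` scope) are hypothetical, and `grep`/`sed` stand in for a JSON parser.

```bash
# Hypothetical helper: print the ID of every service account, one per line.
# ACCESS_TOKEN is a placeholder for an OAuth access token with the org:admin scope.
list_service_account_ids() {
  local page="" body
  while :; do
    # -G sends the data as query parameters; page is added only when non-empty.
    body=$(curl -sSf -G https://api.anthropic.com/v1/organizations/service_accounts \
      -H 'anthropic-version: 2026-10-21' \
      -H "Authorization: Bearer $ACCESS_TOKEN" \
      --data-urlencode 'limit=100' \
      --data-urlencode 'include_archived=true' \
      ${page:+--data-urlencode "page=$page"}) || return 1
    # Print the value of each "id" key on this page.
    printf '%s\n' "$body" | grep -o '"id": *"[^"]*"' | cut -d '"' -f 4
    # A null next_page does not match the quoted pattern, which leaves page empty.
    page=$(printf '%s\n' "$body" | sed -n 's/.*"next_page": *"\([^"]*\)".*/\1/p')
    [ -n "$page" ] || break
  done
}
```

The cursor is opaque, so the loop URL-encodes it and passes it back unchanged. Using the maximum `limit` of 100 keeps the number of requests low.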

### Headers

- `"anthropic-version": optional string`

  The version of the Claude API you want to use.

  For details on versioning and the version history, see the [versioning documentation](https://platform.claude.com/docs/en/api/versioning?sdk=http).

- `"anthropic-beta": optional array of AnthropicBeta`

  Optional header to specify the beta version(s) you want to use.

  - `string`

  - `"computer-use-2024-10-22"`

  - `"computer-use-2025-01-24"`

  - `"output-128k-2025-02-19"`

  - `"mcp-client-2025-04-04"`

  - `"mcp-client-2025-11-20"`

  - `"dev-full-thinking-2025-05-14"`

  - `"interleaved-thinking-2025-05-14"`

  - `"code-execution-2025-05-22"`

  - `"context-1m-2025-08-07"`

  - `"context-management-2025-06-27"`

  - `"model-context-window-exceeded-2025-08-26"`

  - `"fast-mode-2026-02-01"`

  - `"output-300k-2026-03-24"`

  - `"user-profiles-2026-03-24"`

  - `"user-profiles-2026-08-18"`

  - `"user-profiles-2026-09-04"`

  - `"advisor-tool-2026-03-01"`

  - `"managed-agents-2026-04-01"`

  - `"dreaming-2026-04-21"`

  - `"thinking-token-count-2026-05-13"`

  - `"server-side-fallback-2026-06-01"`

  - `"server-side-fallback-2026-07-01"`

  - `"fallback-credit-2026-06-01"`

  - `"fallback-credit-2026-07-01"`

  - `"agent-memory-2026-07-22"`

  - `"mid-conversation-tool-changes-2026-07-01"`

  - `"compact-2026-01-12"`

  - `"computer-use-2025-11-24"`

  - `"mcp-tunnels-2026-06-22"`

  - `"structured-outputs-2025-11-13"`

  - `"task-budgets-2026-03-13"`

  - `"thinking-display-updates-2026-08-18"`

  - `"mid-conversation-output-config-2026-07-01"`

  - `"thinking-binding-controls-2026-08-01"`

  - `"mid-conversation-system-clear-at-2026-08-21"`

  - `"compact-2026-09-04"`

  - `"inline-tools-2026-09-15"`

  - `"mcp-client-2026-09-15"`

  - `"ce-plugins-2026-09-01"`

  - `"spend-limit-reads-2026-09-26"`

  - `"telemetry-destinations-2026-08-11"`

  - `"webhooks-2026-10-07"`

  - `"admin-user-sign-out-2026-10-08"`

  - `"message-threads-2026-08-12"`

  - `"analytics-usage-cost-2026-08-24"`

  - `"experimental-claude-tag-2026-10-21"`

  - `"admin-ip-allowlist-2026-10-22"`

  - `"ce-claude-code-managed-settings-2026-10-06"`

  - `"ce-connectors-2026-09-16"`

  - `"ce-project-tags-2026-10-09"`

  - `"efs-2026-10-01"`

  - `"google-managed-data-controls-2026-09-01"`

  - `"mcp-client-2026-11-21"`

  - `"platform-efs-attestation-2026-11-05"`

  - `"resumption-2026-10-08"`

  - `"thinking-display-titles-2026-12-01"`

  - `"user-profiles-billing-2026-10-01"`

### Returns

- `data: array of BetaServiceAccount`

  - `type: "service_account"`

    default: service_account

  - `id: string`

    Tagged ID of the service account.

  - `archived_at: string or null`

    When this service account was archived, or `null` if it is not archived.

    format: date-time

  - `archived_by_actor_id: string or null`

    Tagged ID (`user_`/`svac_`) of the actor that archived this service account.

  - `created_at: string`

    When this service account was created.

    format: date-time

  - `created_by_actor_id: string or null`

    Tagged ID (`user_`/`svac_`) of the actor that created this service account.

  - `description: string or null`

    Optional free-text description.

  - `name: string`

    Admin-chosen slug identifier.

  - `organization_role: "admin" or "developer"`

    Org-level role. A token with `org:admin` scope can do only what the service account's roles allow. Rules granting `org:admin` are managed in the Console.

    - `"admin"`

    - `"developer"`

  - `updated_at: string`

    When this service account was last updated.

    format: date-time

  - `updated_by_actor_id: string or null`

    Tagged ID (`user_`/`svac_`) of the actor that last updated this service account.

- `next_page: string or null`

  Opaque cursor for the next page, or `null` if there are no more results.

### Example

```bash
curl https://api.anthropic.com/v1/organizations/service_accounts \
    -H 'anthropic-version: 2026-10-21' \
    -H "Authorization: Bearer $ANTHROPIC_API_KEY"
```

#### Response (200)

```json
{
  "data": [
    {
      "id": "svac_01SDCCSbTxrXDpWc1phhtcfK",
      "archived_at": "2019-12-27T18:11:19.117Z",
      "archived_by_actor_id": "archived_by_actor_id",
      "created_at": "2024-10-30T23:58:27.427722Z",
      "created_by_actor_id": "created_by_actor_id",
      "description": "description",
      "name": "ci-deploy-bot",
      "organization_role": "admin",
      "type": "service_account",
      "updated_at": "2024-10-30T23:58:27.427722Z",
      "updated_by_actor_id": "updated_by_actor_id"
    }
  ],
  "next_page": "next_page"
}
```

## Get Service Account

**GET** `/v1/organizations/service_accounts/{service_account_id}`

**Requires an OAuth access token with the `org:admin` scope**, from `ant auth login --scope org:admin` or a workload identity federation rule; Admin API keys are not accepted. See [Manage WIF with the Admin API](https://platform.claude.com/docs/en/manage-claude/wif-admin-api?sdk=http).

Retrieve a service account by its ID (`svac_...`).

### Path parameters

- `service_account_id: string`

  ID of the service account.

### Headers

- `"anthropic-version": optional string`

  The version of the Claude API you want to use.

  For details on versioning and the version history, see the [versioning documentation](https://platform.claude.com/docs/en/api/versioning?sdk=http).

- `"anthropic-beta": optional array of AnthropicBeta`

  Optional header to specify the beta version(s) you want to use.

  - `string`

  - `"computer-use-2024-10-22"`

  - `"computer-use-2025-01-24"`

  - `"output-128k-2025-02-19"`

  - `"mcp-client-2025-04-04"`

  - `"mcp-client-2025-11-20"`

  - `"dev-full-thinking-2025-05-14"`

  - `"interleaved-thinking-2025-05-14"`

  - `"code-execution-2025-05-22"`

  - `"context-1m-2025-08-07"`

  - `"context-management-2025-06-27"`

  - `"model-context-window-exceeded-2025-08-26"`

  - `"fast-mode-2026-02-01"`

  - `"output-300k-2026-03-24"`

  - `"user-profiles-2026-03-24"`

  - `"user-profiles-2026-08-18"`

  - `"user-profiles-2026-09-04"`

  - `"advisor-tool-2026-03-01"`

  - `"managed-agents-2026-04-01"`

  - `"dreaming-2026-04-21"`

  - `"thinking-token-count-2026-05-13"`

  - `"server-side-fallback-2026-06-01"`

  - `"server-side-fallback-2026-07-01"`

  - `"fallback-credit-2026-06-01"`

  - `"fallback-credit-2026-07-01"`

  - `"agent-memory-2026-07-22"`

  - `"mid-conversation-tool-changes-2026-07-01"`

  - `"compact-2026-01-12"`

  - `"computer-use-2025-11-24"`

  - `"mcp-tunnels-2026-06-22"`

  - `"structured-outputs-2025-11-13"`

  - `"task-budgets-2026-03-13"`

  - `"thinking-display-updates-2026-08-18"`

  - `"mid-conversation-output-config-2026-07-01"`

  - `"thinking-binding-controls-2026-08-01"`

  - `"mid-conversation-system-clear-at-2026-08-21"`

  - `"compact-2026-09-04"`

  - `"inline-tools-2026-09-15"`

  - `"mcp-client-2026-09-15"`

  - `"ce-plugins-2026-09-01"`

  - `"spend-limit-reads-2026-09-26"`

  - `"telemetry-destinations-2026-08-11"`

  - `"webhooks-2026-10-07"`

  - `"admin-user-sign-out-2026-10-08"`

  - `"message-threads-2026-08-12"`

  - `"analytics-usage-cost-2026-08-24"`

  - `"experimental-claude-tag-2026-10-21"`

  - `"admin-ip-allowlist-2026-10-22"`

  - `"ce-claude-code-managed-settings-2026-10-06"`

  - `"ce-connectors-2026-09-16"`

  - `"ce-project-tags-2026-10-09"`

  - `"efs-2026-10-01"`

  - `"google-managed-data-controls-2026-09-01"`

  - `"mcp-client-2026-11-21"`

  - `"platform-efs-attestation-2026-11-05"`

  - `"resumption-2026-10-08"`

  - `"thinking-display-titles-2026-12-01"`

  - `"user-profiles-billing-2026-10-01"`

### Returns

- `BetaServiceAccount object`

  Named non-human identity within the caller's organization.

  A service account is a pure identity: a name within an organization.
  Authorization is defined on the resources that reference it (federation rules).

  - `type: "service_account"`

    default: service_account

  - `id: string`

    Tagged ID of the service account.

  - `archived_at: string or null`

    When this service account was archived, or `null` if it is not archived.

    format: date-time

  - `archived_by_actor_id: string or null`

    Tagged ID (`user_`/`svac_`) of the actor that archived this service account.

  - `created_at: string`

    When this service account was created.

    format: date-time

  - `created_by_actor_id: string or null`

    Tagged ID (`user_`/`svac_`) of the actor that created this service account.

  - `description: string or null`

    Optional free-text description.

  - `name: string`

    Admin-chosen slug identifier.

  - `organization_role: "admin" or "developer"`

    Org-level role. A token with `org:admin` scope can do only what the service account's roles allow. Rules granting `org:admin` are managed in the Console.

    - `"admin"`

    - `"developer"`

  - `updated_at: string`

    When this service account was last updated.

    format: date-time

  - `updated_by_actor_id: string or null`

    Tagged ID (`user_`/`svac_`) of the actor that last updated this service account.

### Example

```bash
curl https://api.anthropic.com/v1/organizations/service_accounts/$SERVICE_ACCOUNT_ID \
    -H 'anthropic-version: 2026-10-21' \
    -H "Authorization: Bearer $ANTHROPIC_API_KEY"
```

#### Response (200)

```json
{
  "id": "svac_01SDCCSbTxrXDpWc1phhtcfK",
  "archived_at": "2019-12-27T18:11:19.117Z",
  "archived_by_actor_id": "archived_by_actor_id",
  "created_at": "2024-10-30T23:58:27.427722Z",
  "created_by_actor_id": "created_by_actor_id",
  "description": "description",
  "name": "ci-deploy-bot",
  "organization_role": "admin",
  "type": "service_account",
  "updated_at": "2024-10-30T23:58:27.427722Z",
  "updated_by_actor_id": "updated_by_actor_id"
}
```
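
The response has no separate status field; `archived_at` indicates whether the account is archived. This is a minimal sketch of deriving the state from it. The `service_account_state` function, its `active`/`archived` labels, and the `ACCESS_TOKEN` variable (an OAuth access token with the `org:admin` scope) are hypothetical, and `grep` stands in for a JSON parser.

```bash
# Hypothetical helper: print "active" or "archived" for service account ID $1.
# ACCESS_TOKEN is a placeholder for an OAuth access token with the org:admin scope.
service_account_state() {
  local body
  # -f makes curl exit non-zero on HTTP errors, so no state is printed for them.
  body=$(curl -sSf "https://api.anthropic.com/v1/organizations/service_accounts/$1" \
    -H 'anthropic-version: 2026-10-21' \
    -H "Authorization: Bearer $ACCESS_TOKEN") || return 1
  if printf '%s\n' "$body" | grep -q '"archived_at": *null'; then
    echo active
  else
    echo archived
  fi
}
```

A check like this is useful before an update, since archived service accounts cannot be updated.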

## Update Service Account

**POST** `/v1/organizations/service_accounts/{service_account_id}`

**Requires an OAuth access token with the `org:admin` scope**, from `ant auth login --scope org:admin` or a workload identity federation rule; Admin API keys are not accepted. See [Manage WIF with the Admin API](https://platform.claude.com/docs/en/manage-claude/wif-admin-api?sdk=http).

Update a service account.

Only `description` and `organization_role` are mutable; `name` cannot be
changed. Updating an archived service account returns 400. To set
`organization_role` to `admin` (even when the role is already `admin`), you
may need an interactive credential (a user OAuth token or a Console session).
See [Permissions and constraints](https://platform.claude.com/docs/en/manage-claude/wif-admin-api?sdk=http#permissions-and-constraints).

### Path parameters

- `service_account_id: string`

  ID of the service account to update.

### Headers

- `"anthropic-version": optional string`

  The version of the Claude API you want to use.

  For details on versioning and the version history, see the [versioning documentation](https://platform.claude.com/docs/en/api/versioning?sdk=http).

- `"anthropic-beta": optional array of AnthropicBeta`

  Optional header to specify the beta version(s) you want to use.

  - `string`

  - `"computer-use-2024-10-22"`

  - `"computer-use-2025-01-24"`

  - `"output-128k-2025-02-19"`

  - `"mcp-client-2025-04-04"`

  - `"mcp-client-2025-11-20"`

  - `"dev-full-thinking-2025-05-14"`

  - `"interleaved-thinking-2025-05-14"`

  - `"code-execution-2025-05-22"`

  - `"context-1m-2025-08-07"`

  - `"context-management-2025-06-27"`

  - `"model-context-window-exceeded-2025-08-26"`

  - `"fast-mode-2026-02-01"`

  - `"output-300k-2026-03-24"`

  - `"user-profiles-2026-03-24"`

  - `"user-profiles-2026-08-18"`

  - `"user-profiles-2026-09-04"`

  - `"advisor-tool-2026-03-01"`

  - `"managed-agents-2026-04-01"`

  - `"dreaming-2026-04-21"`

  - `"thinking-token-count-2026-05-13"`

  - `"server-side-fallback-2026-06-01"`

  - `"server-side-fallback-2026-07-01"`

  - `"fallback-credit-2026-06-01"`

  - `"fallback-credit-2026-07-01"`

  - `"agent-memory-2026-07-22"`

  - `"mid-conversation-tool-changes-2026-07-01"`

  - `"compact-2026-01-12"`

  - `"computer-use-2025-11-24"`

  - `"mcp-tunnels-2026-06-22"`

  - `"structured-outputs-2025-11-13"`

  - `"task-budgets-2026-03-13"`

  - `"thinking-display-updates-2026-08-18"`

  - `"mid-conversation-output-config-2026-07-01"`

  - `"thinking-binding-controls-2026-08-01"`

  - `"mid-conversation-system-clear-at-2026-08-21"`

  - `"compact-2026-09-04"`

  - `"inline-tools-2026-09-15"`

  - `"mcp-client-2026-09-15"`

  - `"ce-plugins-2026-09-01"`

  - `"spend-limit-reads-2026-09-26"`

  - `"telemetry-destinations-2026-08-11"`

  - `"webhooks-2026-10-07"`

  - `"admin-user-sign-out-2026-10-08"`

  - `"message-threads-2026-08-12"`

  - `"analytics-usage-cost-2026-08-24"`

  - `"experimental-claude-tag-2026-10-21"`

  - `"admin-ip-allowlist-2026-10-22"`

  - `"ce-claude-code-managed-settings-2026-10-06"`

  - `"ce-connectors-2026-09-16"`

  - `"ce-project-tags-2026-10-09"`

  - `"efs-2026-10-01"`

  - `"google-managed-data-controls-2026-09-01"`

  - `"mcp-client-2026-11-21"`

  - `"platform-efs-attestation-2026-11-05"`

  - `"resumption-2026-10-08"`

  - `"thinking-display-titles-2026-12-01"`

  - `"user-profiles-billing-2026-10-01"`

### Body parameters

- `description: optional string or null`

  Replaces the description. Omit to leave unchanged; send `null` to clear (the field is stored as an empty string).

  maxLength: 2000

- `organization_role: optional "admin" or "developer" or null`

  Replaces the org-level role. Omit or send `null` to leave unchanged.

  - `"admin"`

  - `"developer"`
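
The two fields treat `null` differently: it clears `description` but leaves `organization_role` unchanged. The sketch below sends only the field being changed, so the omitted one keeps its value. All function names and the `ACCESS_TOKEN` variable (an OAuth access token with the `org:admin` scope) are hypothetical, and the escaping assumes a single-line description without control characters.

```bash
# Hypothetical helper: POST JSON body $2 to service account ID $1.
# ACCESS_TOKEN is a placeholder for an OAuth access token with the org:admin scope.
update_service_account() {
  curl -sSf "https://api.anthropic.com/v1/organizations/service_accounts/$1" \
    -H 'Content-Type: application/json' \
    -H 'anthropic-version: 2026-10-21' \
    -H "Authorization: Bearer $ACCESS_TOKEN" \
    -d "$2"
}

# Replace the description; organization_role is omitted, so it is unchanged.
set_description() {
  local escaped
  # Escape backslashes, then double quotes (assumes single-line text).
  escaped=$(printf '%s' "$2" | sed 's/\\/\\\\/g; s/"/\\"/g')
  update_service_account "$1" "$(printf '{"description": "%s"}' "$escaped")"
}

# Clear the description; the API stores it as an empty string.
clear_description() {
  update_service_account "$1" '{"description": null}'
}

# Replace the role ("admin" or "developer"); description is omitted, so it is unchanged.
set_role() {
  update_service_account "$1" "$(printf '{"organization_role": "%s"}' "$2")"
}
```

Omitting `organization_role` from description-only updates also avoids resending `admin`, which may require an interactive credential even when the role does not change.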

### Returns

- `BetaServiceAccount object`

  Named non-human identity within the caller's organization.

  A service account is a pure identity: a name within an organization.
  Authorization is defined on the resources that reference it (federation rules).

  - `type: "service_account"`

    default: service_account

  - `id: string`

    Tagged ID of the service account.

  - `archived_at: string or null`

    When this service account was archived, or `null` if it is not archived.

    format: date-time

  - `archived_by_actor_id: string or null`

    Tagged ID (`user_`/`svac_`) of the actor that archived this service account.

  - `created_at: string`

    When this service account was created.

    format: date-time

  - `created_by_actor_id: string or null`

    Tagged ID (`user_`/`svac_`) of the actor that created this service account.

  - `description: string or null`

    Optional free-text description.

  - `name: string`

    Admin-chosen slug identifier.

  - `organization_role: "admin" or "developer"`

    Org-level role. A token with `org:admin` scope can do only what the service account's roles allow. Rules granting `org:admin` are managed in the Console.

    - `"admin"`

    - `"developer"`

  - `updated_at: string`

    When this service account was last updated.

    format: date-time

  - `updated_by_actor_id: string or null`

    Tagged ID (`user_`/`svac_`) of the actor that last updated this service account.

### Errors

Any method can also return the general [HTTP errors](https://platform.claude.com/docs/en/api/errors?sdk=http).

Each code below is the value of `error.details.error_code` in the response body.

- `sandbox_egress_restricted` (HTTP status 403)

  The request came from a Claude sandbox with restricted network access, which is not allowed to make this request. Send it from outside the sandbox, or from a sandbox with unrestricted network access.

### Example

```bash
curl https://api.anthropic.com/v1/organizations/service_accounts/$SERVICE_ACCOUNT_ID \
    -H 'Content-Type: application/json' \
    -H 'anthropic-version: 2026-10-21' \
    -H "Authorization: Bearer $ANTHROPIC_API_KEY" \
    -d '{}'
```

#### Response (200)

```json
{
  "id": "svac_01SDCCSbTxrXDpWc1phhtcfK",
  "archived_at": "2019-12-27T18:11:19.117Z",
  "archived_by_actor_id": "archived_by_actor_id",
  "created_at": "2024-10-30T23:58:27.427722Z",
  "created_by_actor_id": "created_by_actor_id",
  "description": "description",
  "name": "ci-deploy-bot",
  "organization_role": "admin",
  "type": "service_account",
  "updated_at": "2024-10-30T23:58:27.427722Z",
  "updated_by_actor_id": "updated_by_actor_id"
}
```

## Archive Service Account

**POST** `/v1/organizations/service_accounts/{service_account_id}/archive`

**Requires an OAuth access token with the `org:admin` scope**, from `ant auth login --scope org:admin` or a workload identity federation rule; Admin API keys are not accepted. See [Manage WIF with the Admin API](https://platform.claude.com/docs/en/manage-claude/wif-admin-api?sdk=http).

Archive a service account.

This operation is idempotent: re-archiving returns the service account with
its original `archived_at`. As with issuer archival, the request is rejected
with 400 if any live (non-archived) federation rule still targets this service
account. Archive those rules first, or change their target to another service
account.

### Path parameters

- `service_account_id: string`

  ID of the service account to archive.

### Headers

- `"anthropic-version": optional string`

  The version of the Claude API you want to use.

  For details on versioning and the version history, see the [versioning documentation](https://platform.claude.com/docs/en/api/versioning?sdk=http).

- `"anthropic-beta": optional array of AnthropicBeta`

  Optional header to specify the beta version(s) you want to use.

  - `string`

  - `"computer-use-2024-10-22"`

  - `"computer-use-2025-01-24"`

  - `"output-128k-2025-02-19"`

  - `"mcp-client-2025-04-04"`

  - `"mcp-client-2025-11-20"`

  - `"dev-full-thinking-2025-05-14"`

  - `"interleaved-thinking-2025-05-14"`

  - `"code-execution-2025-05-22"`

  - `"context-1m-2025-08-07"`

  - `"context-management-2025-06-27"`

  - `"model-context-window-exceeded-2025-08-26"`

  - `"fast-mode-2026-02-01"`

  - `"output-300k-2026-03-24"`

  - `"user-profiles-2026-03-24"`

  - `"user-profiles-2026-08-18"`

  - `"user-profiles-2026-09-04"`

  - `"advisor-tool-2026-03-01"`

  - `"managed-agents-2026-04-01"`

  - `"dreaming-2026-04-21"`

  - `"thinking-token-count-2026-05-13"`

  - `"server-side-fallback-2026-06-01"`

  - `"server-side-fallback-2026-07-01"`

  - `"fallback-credit-2026-06-01"`

  - `"fallback-credit-2026-07-01"`

  - `"agent-memory-2026-07-22"`

  - `"mid-conversation-tool-changes-2026-07-01"`

  - `"compact-2026-01-12"`

  - `"computer-use-2025-11-24"`

  - `"mcp-tunnels-2026-06-22"`

  - `"structured-outputs-2025-11-13"`

  - `"task-budgets-2026-03-13"`

  - `"thinking-display-updates-2026-08-18"`

  - `"mid-conversation-output-config-2026-07-01"`

  - `"thinking-binding-controls-2026-08-01"`

  - `"mid-conversation-system-clear-at-2026-08-21"`

  - `"compact-2026-09-04"`

  - `"inline-tools-2026-09-15"`

  - `"mcp-client-2026-09-15"`

  - `"ce-plugins-2026-09-01"`

  - `"spend-limit-reads-2026-09-26"`

  - `"telemetry-destinations-2026-08-11"`

  - `"webhooks-2026-10-07"`

  - `"admin-user-sign-out-2026-10-08"`

  - `"message-threads-2026-08-12"`

  - `"analytics-usage-cost-2026-08-24"`

  - `"experimental-claude-tag-2026-10-21"`

  - `"admin-ip-allowlist-2026-10-22"`

  - `"ce-claude-code-managed-settings-2026-10-06"`

  - `"ce-connectors-2026-09-16"`

  - `"ce-project-tags-2026-10-09"`

  - `"efs-2026-10-01"`

  - `"google-managed-data-controls-2026-09-01"`

  - `"mcp-client-2026-11-21"`

  - `"platform-efs-attestation-2026-11-05"`

  - `"resumption-2026-10-08"`

  - `"thinking-display-titles-2026-12-01"`

  - `"user-profiles-billing-2026-10-01"`

### Returns

- `BetaServiceAccount object`

  Named non-human identity within the caller's organization.

  A service account is a pure identity: a name within an organization.
  Authorization is defined on the resources that reference it (federation rules).

  - `type: "service_account"`

    default: service_account

  - `id: string`

    Tagged ID of the service account.

  - `archived_at: string or null`

    When this service account was archived, or `null` if it is not archived.

    format: date-time

  - `archived_by_actor_id: string or null`

    Tagged ID (`user_`/`svac_`) of the actor that archived this service account.

  - `created_at: string`

    When this service account was created.

    format: date-time

  - `created_by_actor_id: string or null`

    Tagged ID (`user_`/`svac_`) of the actor that created this service account.

  - `description: string or null`

    Optional free-text description.

  - `name: string`

    Admin-chosen slug identifier.

  - `organization_role: "admin" or "developer"`

    Org-level role. A token with `org:admin` scope can do only what the service account's roles allow. Rules granting `org:admin` are managed in the Console.

    - `"admin"`

    - `"developer"`

  - `updated_at: string`

    When this service account was last updated.

    format: date-time

  - `updated_by_actor_id: string or null`

    Tagged ID (`user_`/`svac_`) of the actor that last updated this service account.

### Errors

Any method can also return the general [HTTP errors](https://platform.claude.com/docs/en/api/errors?sdk=http).

Each code below is the value of `error.details.error_code` in the response body.

- `api_key_requester_unconfirmed` (HTTP status 403)

  The API could not confirm that this request came from your organization, so it refused a change to an API key.

  - If you were updating an API key, the key did not change.

  - If you were archiving a service account, it is archived, but some of its API keys are not.

  - If you were removing a user, they are still a member, but they may be signed out and some of their API keys may be turned off.

  It is safe to send the same request again. If the error continues, contact Anthropic support and give them the `request_id` from this response.

- `sandbox_egress_restricted` (HTTP status 403)

  The request came from a Claude sandbox with restricted network access, which is not allowed to make this request. Send it from outside the sandbox, or from a sandbox with unrestricted network access.
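
Of these two codes, only `api_key_requester_unconfirmed` is worth retrying from the same place: archiving is idempotent and the request is safe to resend. The following is a minimal sketch of that logic. The `archive_service_account` function, the three-attempt limit, the sleep intervals, and the `ACCESS_TOKEN` variable (an OAuth access token with the `org:admin` scope) are hypothetical choices.

```bash
# Hypothetical helper: archive service account ID $1, retrying only on
# api_key_requester_unconfirmed. The attempt count and delays are assumptions.
# ACCESS_TOKEN is a placeholder for an OAuth access token with the org:admin scope.
archive_service_account() {
  local attempt response http_status
  for attempt in 1 2 3; do
    # -w appends the status code on its own line after the response body.
    response=$(curl -sS -w '\n%{http_code}' -X POST \
      "https://api.anthropic.com/v1/organizations/service_accounts/$1/archive" \
      -H 'Content-Length: 0' \
      -H 'anthropic-version: 2026-10-21' \
      -H "Authorization: Bearer $ACCESS_TOKEN") || return 1
    http_status=$(printf '%s\n' "$response" | tail -n 1)
    if [ "$http_status" = 200 ]; then
      printf '%s\n' "$response" | sed '$d'   # print the body without the status line
      return 0
    fi
    case $response in
      *'"api_key_requester_unconfirmed"'*)
        [ "$attempt" -eq 3 ] || sleep "$attempt" ;;   # wait, then try again
      *) break ;;   # for example, 400 when live federation rules still target the account
    esac
  done
  # Print the failing response so its details are available for a support request.
  printf '%s\n' "$response" >&2
  return 1
}
```

Other failures stop immediately in this sketch. A 400 caused by live federation rules needs those rules archived or retargeted first, and `sandbox_egress_restricted` needs a different network environment.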

### Example

```bash
curl https://api.anthropic.com/v1/organizations/service_accounts/$SERVICE_ACCOUNT_ID/archive \
    -X POST \
    -H 'Content-Length: 0' \
    -H 'anthropic-version: 2026-10-21' \
    -H "Authorization: Bearer $ANTHROPIC_API_KEY"
```

#### Response (200)

```json
{
  "id": "svac_01SDCCSbTxrXDpWc1phhtcfK",
  "archived_at": "2019-12-27T18:11:19.117Z",
  "archived_by_actor_id": "archived_by_actor_id",
  "created_at": "2024-10-30T23:58:27.427722Z",
  "created_by_actor_id": "created_by_actor_id",
  "description": "description",
  "name": "ci-deploy-bot",
  "organization_role": "admin",
  "type": "service_account",
  "updated_at": "2024-10-30T23:58:27.427722Z",
  "updated_by_actor_id": "updated_by_actor_id"
}
```

## Domain types

### Beta Service Account

- `BetaServiceAccount object`

  Named non-human identity within the caller's organization.

  A service account is a pure identity: a name within an organization.
  Authorization is defined on the resources that reference it (federation rules).

  - `type: "service_account"`

    default: service_account

  - `id: string`

    Tagged ID of the service account.

  - `archived_at: string or null`

    When this service account was archived, or `null` if it is not archived.

    format: date-time

  - `archived_by_actor_id: string or null`

    Tagged ID (`user_`/`svac_`) of the actor that archived this service account.

  - `created_at: string`

    When this service account was created.

    format: date-time

  - `created_by_actor_id: string or null`

    Tagged ID (`user_`/`svac_`) of the actor that created this service account.

  - `description: string or null`

    Optional free-text description.

  - `name: string`

    Admin-chosen slug identifier.

  - `organization_role: "admin" or "developer"`

    Org-level role. A token with `org:admin` scope can do only what the service account's roles allow. Rules granting `org:admin` are managed in the Console.

    - `"admin"`

    - `"developer"`

  - `updated_at: string`

    When this service account was last updated.

    format: date-time

  - `updated_by_actor_id: string or null`

    Tagged ID (`user_`/`svac_`) of the actor that last updated this service account.

### Beta Service Account Workspace Member

- `BetaServiceAccountWorkspaceMember object`

  - `type: "service_account_workspace_member"`

    default: service_account_workspace_member

  - `created_by_actor_id: string or null`

    Tagged ID (`user_...`/`svac_...`) of the actor that created this membership.

  - `implicit: boolean or null`

    `true` when this is the implicit default-workspace membership that every service account has when no explicit membership exists. Implicit memberships have the role `workspace_user` and cannot be removed.

  - `service_account_id: string`

    Tagged service account ID (`svac_...`).

  - `workspace_id: string`

    Tagged workspace ID (`wrkspc_...`).

  - `workspace_role: BetaWorkspaceRole`

    Role of the service account in this workspace. Service accounts cannot hold the `workspace_billing` role.

    - `"workspace_admin"`

    - `"workspace_billing"`

    - `"workspace_developer"`

    - `"workspace_restricted_developer"`

    - `"workspace_user"`
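
Because implicit memberships cannot be removed, a cleanup script may want to skip them. A minimal sketch, assuming the `implicit` field has already been extracted as `true`, `false`, or `null`. The function name `membership_removable` is hypothetical.

```bash
# Hypothetical helper: report whether a membership is worth trying to remove.
# $1 is the value of the `implicit` field.
membership_removable() {
  case "$1" in
    true) echo "no" ;;   # implicit default-workspace membership persists
    false) echo "yes" ;;
    *) echo "unknown" ;; # null
  esac
}

membership_removable true  # prints no
```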

## Service Accounts › Workspaces

### Add Workspace To Service Account

**POST** `/v1/organizations/service_accounts/{service_account_id}/workspaces`

**Requires an OAuth access token with the `org:admin` scope**, from `ant auth login --scope org:admin` or a workload identity federation rule; Admin API keys are not accepted. See [Manage WIF with the Admin API](https://platform.claude.com/docs/en/manage-claude/wif-admin-api?sdk=http).

Add a service account to a workspace with the given `workspace_role`.

This endpoint mirrors `POST /workspaces/{workspace_id}/service_accounts`,
addressed from the service-account side; both create the same membership.
If the service account is already an explicit member of the workspace, its
`workspace_role` is replaced with the value supplied here. Requests that
target an archived workspace return 400. Requests to add an archived
service account are rejected.
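
Since a repeated request replaces the role, one call can both grant and change access. A minimal sketch, assuming `OAUTH_ACCESS_TOKEN` (a placeholder name) holds an `org:admin` token and that IDs and roles need no JSON escaping. The function name `set_workspace_role` and the IDs in the usage comments are hypothetical.

```bash
# Hypothetical helper: add a membership, or replace the role of an existing one.
# Assumption: OAUTH_ACCESS_TOKEN holds an OAuth token with the org:admin scope.
set_workspace_role() {
  sa_id="$1"; ws_id="$2"; role="$3"
  # --fail makes curl exit non-zero on HTTP errors such as 400.
  curl --silent --show-error --fail \
    "https://api.anthropic.com/v1/organizations/service_accounts/$sa_id/workspaces" \
    -H 'Content-Type: application/json' \
    -H 'anthropic-version: 2026-10-21' \
    -H "Authorization: Bearer $OAUTH_ACCESS_TOKEN" \
    -d "{\"workspace_id\": \"$ws_id\", \"workspace_role\": \"$role\"}"
}

# Usage with hypothetical IDs: the second call replaces the role set by the first.
# set_workspace_role svac_example wrkspc_example workspace_developer
# set_workspace_role svac_example wrkspc_example workspace_user
```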

#### Path parameters

- `service_account_id: string`

  ID of the service account.

#### Headers

- `"anthropic-version": optional string`

  The version of the Claude API you want to use.

  Read more about versioning and our version history [here](https://platform.claude.com/docs/en/api/versioning?sdk=http).

- `"anthropic-beta": optional array of AnthropicBeta`

  Optional header to specify the beta version(s) you want to use.

  - `string`

  - `"computer-use-2024-10-22"`

  - `"computer-use-2025-01-24"`

  - `"output-128k-2025-02-19"`

  - `"mcp-client-2025-04-04"`

  - `"mcp-client-2025-11-20"`

  - `"dev-full-thinking-2025-05-14"`

  - `"interleaved-thinking-2025-05-14"`

  - `"code-execution-2025-05-22"`

  - `"context-1m-2025-08-07"`

  - `"context-management-2025-06-27"`

  - `"model-context-window-exceeded-2025-08-26"`

  - `"fast-mode-2026-02-01"`

  - `"output-300k-2026-03-24"`

  - `"user-profiles-2026-03-24"`

  - `"user-profiles-2026-08-18"`

  - `"user-profiles-2026-09-04"`

  - `"advisor-tool-2026-03-01"`

  - `"managed-agents-2026-04-01"`

  - `"dreaming-2026-04-21"`

  - `"thinking-token-count-2026-05-13"`

  - `"server-side-fallback-2026-06-01"`

  - `"server-side-fallback-2026-07-01"`

  - `"fallback-credit-2026-06-01"`

  - `"fallback-credit-2026-07-01"`

  - `"agent-memory-2026-07-22"`

  - `"mid-conversation-tool-changes-2026-07-01"`

  - `"compact-2026-01-12"`

  - `"computer-use-2025-11-24"`

  - `"mcp-tunnels-2026-06-22"`

  - `"structured-outputs-2025-11-13"`

  - `"task-budgets-2026-03-13"`

  - `"thinking-display-updates-2026-08-18"`

  - `"mid-conversation-output-config-2026-07-01"`

  - `"thinking-binding-controls-2026-08-01"`

  - `"mid-conversation-system-clear-at-2026-08-21"`

  - `"compact-2026-09-04"`

  - `"inline-tools-2026-09-15"`

  - `"mcp-client-2026-09-15"`

  - `"ce-plugins-2026-09-01"`

  - `"spend-limit-reads-2026-09-26"`

  - `"telemetry-destinations-2026-08-11"`

  - `"webhooks-2026-10-07"`

  - `"admin-user-sign-out-2026-10-08"`

  - `"message-threads-2026-08-12"`

  - `"analytics-usage-cost-2026-08-24"`

  - `"experimental-claude-tag-2026-10-21"`

  - `"admin-ip-allowlist-2026-10-22"`

  - `"ce-claude-code-managed-settings-2026-10-06"`

  - `"ce-connectors-2026-09-16"`

  - `"ce-project-tags-2026-10-09"`

  - `"efs-2026-10-01"`

  - `"google-managed-data-controls-2026-09-01"`

  - `"mcp-client-2026-11-21"`

  - `"platform-efs-attestation-2026-11-05"`

  - `"resumption-2026-10-08"`

  - `"thinking-display-titles-2026-12-01"`

  - `"user-profiles-billing-2026-10-01"`

#### Body parameters

- `workspace_id: string`

  Tagged workspace ID to add the service account to.

- `workspace_role: BetaNoBillingWorkspaceRole`

  Role to assign to the service account in this workspace.

  - `"workspace_admin"`

  - `"workspace_developer"`

  - `"workspace_restricted_developer"`

  - `"workspace_user"`
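
The request accepts only the four roles listed above, so `workspace_billing` can be caught before sending. A minimal sketch of building the body with that check, assuming the workspace ID needs no JSON escaping. The function name `add_workspace_body` and the sample ID are hypothetical.

```bash
# Hypothetical helper: print the JSON body, or fail for a role not listed above.
add_workspace_body() {
  case "$2" in
    workspace_admin|workspace_developer|workspace_restricted_developer|workspace_user) ;;
    *) echo "unsupported workspace_role: $2" >&2; return 1 ;;
  esac
  # Assumption: $1 is a tagged ID with no characters that need escaping.
  printf '{"workspace_id": "%s", "workspace_role": "%s"}\n' "$1" "$2"
}

add_workspace_body wrkspc_example workspace_developer  # hypothetical ID
```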

#### Returns

- `BetaServiceAccountWorkspaceMember object`

  - `type: "service_account_workspace_member"`

    default: service_account_workspace_member

  - `created_by_actor_id: string or null`

    Tagged ID (`user_...`/`svac_...`) of the actor who created this membership.

  - `implicit: boolean or null`

    True when this is the implicit default-workspace membership, which a service account has whenever it holds no explicit membership in the default workspace. Implicit memberships have role `workspace_user` and cannot be removed.

  - `service_account_id: string`

    Tagged service account ID (`svac_...`).

  - `workspace_id: string`

    Tagged workspace ID (`wrkspc_...`).

  - `workspace_role: BetaWorkspaceRole`

    Role of the service account in this workspace. Service accounts cannot hold the `workspace_billing` role.

    - `"workspace_admin"`

    - `"workspace_billing"`

    - `"workspace_developer"`

    - `"workspace_restricted_developer"`

    - `"workspace_user"`

#### Errors

Any method can also return the general [HTTP errors](https://platform.claude.com/docs/en/api/errors?sdk=http).

Each code below is the value of `error.details.error_code` in the response body.

- `sandbox_egress_restricted` (HTTP status 403)

  The request came from a Claude sandbox with restricted network access, which is not allowed to make this request. Send it from outside the sandbox, or from a sandbox with unrestricted network access.
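
A minimal sketch of branching on that code. It assumes the body contains a single `error_code` key, so a `sed` match stands in for a JSON parser. The sample body is trimmed to the documented path, and the function names are hypothetical.

```bash
# Hypothetical helper: read a response body on stdin and print its error_code.
# Assumption: "error_code" appears at most once, as error.details.error_code.
error_code() {
  sed -n 's/.*"error_code": *"\([^"]*\)".*/\1/p'
}

# Hypothetical helper: map the code in a body to a next step.
error_advice() {
  case "$(printf '%s\n' "$1" | error_code)" in
    sandbox_egress_restricted) echo "resend from outside the restricted sandbox" ;;
    *) echo "see the general HTTP errors" ;;
  esac
}

error_advice '{"error": {"details": {"error_code": "sandbox_egress_restricted"}}}'
```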

#### Example

```bash
curl https://api.anthropic.com/v1/organizations/service_accounts/$SERVICE_ACCOUNT_ID/workspaces \
    -H 'Content-Type: application/json' \
    -H 'anthropic-version: 2026-10-21' \
    -H "Authorization: Bearer $ANTHROPIC_API_KEY" \
    -d '{
          "workspace_id": "workspace_id",
          "workspace_role": "workspace_admin"
        }'
```

##### Response (200)

```json
{
  "created_by_actor_id": "created_by_actor_id",
  "implicit": true,
  "service_account_id": "service_account_id",
  "type": "service_account_workspace_member",
  "workspace_id": "workspace_id",
  "workspace_role": "workspace_admin"
}
```

### List Workspaces For Service Account

**GET** `/v1/organizations/service_accounts/{service_account_id}/workspaces`

**Requires an OAuth access token with the `org:admin` scope**, from `ant auth login --scope org:admin` or a workload identity federation rule; Admin API keys are not accepted. See [Manage WIF with the Admin API](https://platform.claude.com/docs/en/manage-claude/wif-admin-api?sdk=http).

List the workspaces a service account is a member of.

Each entry includes the service account's `workspace_role` in that
workspace. Use `limit` and the `next_page` cursor to paginate.

When the service account has no explicit default-workspace membership, the
implicit (`implicit: true`) membership is returned as the first entry on
the first page. With `limit=1`, the first page may therefore return up to 2
entries (the implicit entry plus one explicit membership) so that a
pagination cursor can be derived.

Memberships are returned only while the service account is active. Without
a `page` cursor, an archived service account returns an empty list.

A `page` cursor that does not match an active membership returns a 400
invalid-request error. A cursor stops matching when the membership is
removed, the workspace is deleted, or the service account is archived. To
recover, restart pagination from the first page.
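
The pagination and recovery rules can be sketched as a loop that discards partial results and starts over when a cursor goes stale. This assumes `OAUTH_ACCESS_TOKEN` (a placeholder name) holds an `org:admin` token, treats any 400 on a cursor request as a stale cursor, and uses `grep` and `sed` in place of a JSON parser. The function names and the limit of 3 restarts are hypothetical.

```bash
# Hypothetical helper: print one page body, then the HTTP status on the last line.
# Assumption: OAUTH_ACCESS_TOKEN holds an OAuth token with the org:admin scope.
fetch_page() {
  url="https://api.anthropic.com/v1/organizations/service_accounts/$1/workspaces"
  cursor="$2"
  set -- --data-urlencode "limit=100"
  if [ -n "$cursor" ]; then
    set -- "$@" --data-urlencode "page=$cursor"
  fi
  # --get sends the --data-urlencode values as query parameters.
  curl --silent --get "$url" "$@" \
    -H 'anthropic-version: 2026-10-21' \
    -H "Authorization: Bearer $OAUTH_ACCESS_TOKEN" \
    --write-out '\n%{http_code}'
}

# Hypothetical helper: print every workspace ID, one per line.
list_workspace_ids() {
  page=""; ids=""; restarts=0
  while :; do
    response=$(fetch_page "$1" "$page")
    http_code=$(printf '%s\n' "$response" | tail -n 1)
    body=$(printf '%s\n' "$response" | sed '$d')
    # Assumption: a 400 on a cursor request means the cursor went stale.
    if [ "$http_code" = 400 ] && [ -n "$page" ] && [ "$restarts" -lt 3 ]; then
      page=""; ids=""; restarts=$((restarts + 1))
      continue
    fi
    [ "$http_code" = 200 ] || return 1
    ids="$ids $(printf '%s\n' "$body" | grep -o '"workspace_id": *"[^"]*"' | cut -d'"' -f4)"
    # A null next_page does not match the pattern, leaving page empty.
    page=$(printf '%s\n' "$body" | sed -n 's/.*"next_page": *"\([^"]*\)".*/\1/p')
    [ -n "$page" ] || break
  done
  for id in $ids; do echo "$id"; done
}

# Usage: list_workspace_ids "$SERVICE_ACCOUNT_ID"
```

The loop stops on a null `next_page` rather than by counting entries. With `limit=1`, the first page may return up to 2 entries.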

#### Path parameters

- `service_account_id: string`

  ID of the service account.

#### Query parameters

- `limit: optional number`

  Number of results per page.

  default: 20, minimum: 1, maximum: 100

- `page: optional string`

  Opaque cursor from a previous response's `next_page`.

#### Headers

- `"anthropic-version": optional string`

  The version of the Claude API you want to use.

  Read more about versioning and our version history [here](https://platform.claude.com/docs/en/api/versioning?sdk=http).

- `"anthropic-beta": optional array of AnthropicBeta`

  Optional header to specify the beta version(s) you want to use.

  - `string`

  - `"computer-use-2024-10-22"`

  - `"computer-use-2025-01-24"`

  - `"output-128k-2025-02-19"`

  - `"mcp-client-2025-04-04"`

  - `"mcp-client-2025-11-20"`

  - `"dev-full-thinking-2025-05-14"`

  - `"interleaved-thinking-2025-05-14"`

  - `"code-execution-2025-05-22"`

  - `"context-1m-2025-08-07"`

  - `"context-management-2025-06-27"`

  - `"model-context-window-exceeded-2025-08-26"`

  - `"fast-mode-2026-02-01"`

  - `"output-300k-2026-03-24"`

  - `"user-profiles-2026-03-24"`

  - `"user-profiles-2026-08-18"`

  - `"user-profiles-2026-09-04"`

  - `"advisor-tool-2026-03-01"`

  - `"managed-agents-2026-04-01"`

  - `"dreaming-2026-04-21"`

  - `"thinking-token-count-2026-05-13"`

  - `"server-side-fallback-2026-06-01"`

  - `"server-side-fallback-2026-07-01"`

  - `"fallback-credit-2026-06-01"`

  - `"fallback-credit-2026-07-01"`

  - `"agent-memory-2026-07-22"`

  - `"mid-conversation-tool-changes-2026-07-01"`

  - `"compact-2026-01-12"`

  - `"computer-use-2025-11-24"`

  - `"mcp-tunnels-2026-06-22"`

  - `"structured-outputs-2025-11-13"`

  - `"task-budgets-2026-03-13"`

  - `"thinking-display-updates-2026-08-18"`

  - `"mid-conversation-output-config-2026-07-01"`

  - `"thinking-binding-controls-2026-08-01"`

  - `"mid-conversation-system-clear-at-2026-08-21"`

  - `"compact-2026-09-04"`

  - `"inline-tools-2026-09-15"`

  - `"mcp-client-2026-09-15"`

  - `"ce-plugins-2026-09-01"`

  - `"spend-limit-reads-2026-09-26"`

  - `"telemetry-destinations-2026-08-11"`

  - `"webhooks-2026-10-07"`

  - `"admin-user-sign-out-2026-10-08"`

  - `"message-threads-2026-08-12"`

  - `"analytics-usage-cost-2026-08-24"`

  - `"experimental-claude-tag-2026-10-21"`

  - `"admin-ip-allowlist-2026-10-22"`

  - `"ce-claude-code-managed-settings-2026-10-06"`

  - `"ce-connectors-2026-09-16"`

  - `"ce-project-tags-2026-10-09"`

  - `"efs-2026-10-01"`

  - `"google-managed-data-controls-2026-09-01"`

  - `"mcp-client-2026-11-21"`

  - `"platform-efs-attestation-2026-11-05"`

  - `"resumption-2026-10-08"`

  - `"thinking-display-titles-2026-12-01"`

  - `"user-profiles-billing-2026-10-01"`

#### Returns

- `data: array of BetaServiceAccountWorkspaceMember`

  - `type: "service_account_workspace_member"`

    default: service_account_workspace_member

  - `created_by_actor_id: string or null`

    Tagged ID (`user_...`/`svac_...`) of the actor who created this membership.

  - `implicit: boolean or null`

    True when this is the implicit default-workspace membership, which a service account has whenever it holds no explicit membership in the default workspace. Implicit memberships have role `workspace_user` and cannot be removed.

  - `service_account_id: string`

    Tagged service account ID (`svac_...`).

  - `workspace_id: string`

    Tagged workspace ID (`wrkspc_...`).

  - `workspace_role: BetaWorkspaceRole`

    Role of the service account in this workspace. Service accounts cannot hold the `workspace_billing` role.

    - `"workspace_admin"`

    - `"workspace_billing"`

    - `"workspace_developer"`

    - `"workspace_restricted_developer"`

    - `"workspace_user"`

- `next_page: string or null`

  Opaque cursor for the next page, or null if there are no more results.

#### Example

```bash
curl https://api.anthropic.com/v1/organizations/service_accounts/$SERVICE_ACCOUNT_ID/workspaces \
    -H 'anthropic-version: 2026-10-21' \
    -H "Authorization: Bearer $ANTHROPIC_API_KEY"
```

##### Response (200)

```json
{
  "data": [
    {
      "created_by_actor_id": "created_by_actor_id",
      "implicit": true,
      "service_account_id": "service_account_id",
      "type": "service_account_workspace_member",
      "workspace_id": "workspace_id",
      "workspace_role": "workspace_admin"
    }
  ],
  "next_page": "next_page"
}
```

### Remove Workspace From Service Account

**DELETE** `/v1/organizations/service_accounts/{service_account_id}/workspaces/{workspace_id}`

**Requires an OAuth access token with the `org:admin` scope**, from `ant auth login --scope org:admin` or a workload identity federation rule; Admin API keys are not accepted. See [Manage WIF with the Admin API](https://platform.claude.com/docs/en/manage-claude/wif-admin-api?sdk=http).

Remove a service account from a workspace.

This endpoint mirrors `DELETE /workspaces/{workspace_id}/service_accounts/{service_account_id}`,
addressed from the service-account side. Removal is idempotent: it returns
200 even if the membership was already removed. A DELETE against the
implicit default-workspace membership also returns 200, but it is a no-op
and the membership persists. Deleting an explicit default-workspace
membership reverts the service account to the implicit `workspace_user`
membership. Requests that target an archived workspace return 400.
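
A 200 therefore does not always mean access is gone. A minimal sketch of reporting the outcome, assuming `OAUTH_ACCESS_TOKEN` holds an `org:admin` token and `DEFAULT_WORKSPACE_ID` holds the default workspace's ID (both placeholder names). The function names are hypothetical.

```bash
# Hypothetical helper: send the DELETE and print only the HTTP status.
# Assumption: OAUTH_ACCESS_TOKEN holds an OAuth token with the org:admin scope.
delete_membership() {
  curl --silent --output /dev/null --write-out '%{http_code}' -X DELETE \
    "https://api.anthropic.com/v1/organizations/service_accounts/$1/workspaces/$2" \
    -H 'anthropic-version: 2026-10-21' \
    -H "Authorization: Bearer $OAUTH_ACCESS_TOKEN"
}

# Hypothetical helper: describe what access remains after the DELETE.
# Assumption: DEFAULT_WORKSPACE_ID is set by the caller.
remove_and_report() {
  http_code=$(delete_membership "$1" "$2")
  if [ "$http_code" != 200 ]; then
    echo "failed with HTTP $http_code" >&2  # for example, 400 for an archived workspace
    return 1
  fi
  if [ "$2" = "$DEFAULT_WORKSPACE_ID" ]; then
    echo "implicit workspace_user membership remains"
  else
    echo "not a member"  # removed now or by an earlier request
  fi
}

# Usage: remove_and_report "$SERVICE_ACCOUNT_ID" "$WORKSPACE_ID"
```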

#### Path parameters

- `service_account_id: string`

  ID of the service account.

- `workspace_id: string`

  ID of the workspace.

#### Headers

- `"anthropic-version": optional string`

  The version of the Claude API you want to use.

  Read more about versioning and our version history [here](https://platform.claude.com/docs/en/api/versioning?sdk=http).

- `"anthropic-beta": optional array of AnthropicBeta`

  Optional header to specify the beta version(s) you want to use.

  - `string`

  - `"computer-use-2024-10-22"`

  - `"computer-use-2025-01-24"`

  - `"output-128k-2025-02-19"`

  - `"mcp-client-2025-04-04"`

  - `"mcp-client-2025-11-20"`

  - `"dev-full-thinking-2025-05-14"`

  - `"interleaved-thinking-2025-05-14"`

  - `"code-execution-2025-05-22"`

  - `"context-1m-2025-08-07"`

  - `"context-management-2025-06-27"`

  - `"model-context-window-exceeded-2025-08-26"`

  - `"fast-mode-2026-02-01"`

  - `"output-300k-2026-03-24"`

  - `"user-profiles-2026-03-24"`

  - `"user-profiles-2026-08-18"`

  - `"user-profiles-2026-09-04"`

  - `"advisor-tool-2026-03-01"`

  - `"managed-agents-2026-04-01"`

  - `"dreaming-2026-04-21"`

  - `"thinking-token-count-2026-05-13"`

  - `"server-side-fallback-2026-06-01"`

  - `"server-side-fallback-2026-07-01"`

  - `"fallback-credit-2026-06-01"`

  - `"fallback-credit-2026-07-01"`

  - `"agent-memory-2026-07-22"`

  - `"mid-conversation-tool-changes-2026-07-01"`

  - `"compact-2026-01-12"`

  - `"computer-use-2025-11-24"`

  - `"mcp-tunnels-2026-06-22"`

  - `"structured-outputs-2025-11-13"`

  - `"task-budgets-2026-03-13"`

  - `"thinking-display-updates-2026-08-18"`

  - `"mid-conversation-output-config-2026-07-01"`

  - `"thinking-binding-controls-2026-08-01"`

  - `"mid-conversation-system-clear-at-2026-08-21"`

  - `"compact-2026-09-04"`

  - `"inline-tools-2026-09-15"`

  - `"mcp-client-2026-09-15"`

  - `"ce-plugins-2026-09-01"`

  - `"spend-limit-reads-2026-09-26"`

  - `"telemetry-destinations-2026-08-11"`

  - `"webhooks-2026-10-07"`

  - `"admin-user-sign-out-2026-10-08"`

  - `"message-threads-2026-08-12"`

  - `"analytics-usage-cost-2026-08-24"`

  - `"experimental-claude-tag-2026-10-21"`

  - `"admin-ip-allowlist-2026-10-22"`

  - `"ce-claude-code-managed-settings-2026-10-06"`

  - `"ce-connectors-2026-09-16"`

  - `"ce-project-tags-2026-10-09"`

  - `"efs-2026-10-01"`

  - `"google-managed-data-controls-2026-09-01"`

  - `"mcp-client-2026-11-21"`

  - `"platform-efs-attestation-2026-11-05"`

  - `"resumption-2026-10-08"`

  - `"thinking-display-titles-2026-12-01"`

  - `"user-profiles-billing-2026-10-01"`

#### Returns

- `type: "service_account_workspace_member_deleted"`

  default: service_account_workspace_member_deleted

- `service_account_id: string`

  Tagged service account ID (`svac_...`) named in the delete request. Removal is idempotent; see the endpoint description for the implicit-membership no-op.

- `workspace_id: string`

  Tagged workspace ID (`wrkspc_...`) named in the delete request.

#### Errors

Any method can also return the general [HTTP errors](https://platform.claude.com/docs/en/api/errors?sdk=http).

Each code below is the value of `error.details.error_code` in the response body.

- `sandbox_egress_restricted` (HTTP status 403)

  The request came from a Claude sandbox with restricted network access, which is not allowed to make this request. Send it from outside the sandbox, or from a sandbox with unrestricted network access.

#### Example

```bash
curl https://api.anthropic.com/v1/organizations/service_accounts/$SERVICE_ACCOUNT_ID/workspaces/$WORKSPACE_ID \
    -X DELETE \
    -H 'anthropic-version: 2026-10-21' \
    -H "Authorization: Bearer $ANTHROPIC_API_KEY"
```

##### Response (200)

```json
{
  "service_account_id": "service_account_id",
  "type": "service_account_workspace_member_deleted",
  "workspace_id": "workspace_id"
}
```