---
title: Service Accounts
url: https://platform.claude.com/docs/en/api/beta/organization/workspaces/service_accounts
---

# Service Accounts

## List Service Account Workspace Members

**GET** `/v1/organizations/workspaces/{workspace_id}/service_accounts`

**Requires an OAuth access token with the `org:admin` scope**, from `ant auth login --scope org:admin` or a workload identity federation rule; Admin API keys are not accepted. See [Manage WIF with the Admin API](https://platform.claude.com/docs/en/manage-claude/wif-admin-api?sdk=http).

List the service accounts that are members of a workspace.

Each entry includes the service account's `workspace_role`. To paginate,
set `limit` and pass each response's `next_page` cursor as the `page`
parameter of the next request. Archived workspaces return 400; use
`GET /service_accounts/{id}/workspaces` to audit memberships of an
archived workspace. The results omit the implicit default-workspace
membership and the memberships of archived service accounts.
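
The following is a minimal sketch of the pagination loop: it requests pages until `next_page` is `null` and prints each service account ID. The function name `list_service_account_ids` and the variable `ACCESS_TOKEN` are hypothetical, and the `grep`/`sed` extraction assumes that IDs and cursors contain no escaped quotes.

```bash
# Hypothetical helper: print the ID of every listed service account.
# Assumption: ACCESS_TOKEN holds an OAuth access token with the org:admin scope.
list_service_account_ids() {
  local url="https://api.anthropic.com/v1/organizations/workspaces/$1/service_accounts"
  local page="" body
  while :; do
    # Build the query string; omit `page` on the first request.
    set -- -d "limit=100"
    if [ -n "$page" ]; then
      set -- "$@" --data-urlencode "page=$page"
    fi

    # -G sends the data arguments as GET query parameters; -f fails on HTTP errors.
    body=$(curl -sSf -G "$url" "$@" \
      -H 'anthropic-version: 2026-10-21' \
      -H "Authorization: Bearer $ACCESS_TOKEN") || return 1

    # Assumption: values contain no escaped quotes.
    printf '%s\n' "$body" | grep -o '"service_account_id": *"[^"]*"' | cut -d '"' -f 4

    # A null next_page does not match the pattern, which leaves `page` empty.
    page=$(printf '%s\n' "$body" | sed -n 's/.*"next_page": *"\([^"]*\)".*/\1/p')
    [ -n "$page" ] || break
  done
}
```

Call it as `list_service_account_ids "$WORKSPACE_ID"`. The cursor is opaque, so the sketch URL-encodes it rather than assuming it is safe in a query string. A JSON parser such as `jq` is more robust than pattern matching for production scripts.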

### Path parameters

- `workspace_id: string`

  ID of the workspace.

### Query parameters

- `limit: optional number`

  Number of results per page.

  default: 20, minimum: 1, maximum: 100

- `page: optional string`

  Opaque cursor from a previous response's `next_page`.

### Headers

- `"anthropic-version": optional string`

  The version of the Claude API you want to use.

  See the [versioning documentation](https://platform.claude.com/docs/en/api/versioning?sdk=http) for details and the version history.

- `"anthropic-beta": optional array of AnthropicBeta`

  Optional header to specify the beta version(s) you want to use.

  - `string`

  - `"computer-use-2024-10-22"`

  - `"computer-use-2025-01-24"`

  - `"output-128k-2025-02-19"`

  - `"mcp-client-2025-04-04"`

  - `"mcp-client-2025-11-20"`

  - `"dev-full-thinking-2025-05-14"`

  - `"interleaved-thinking-2025-05-14"`

  - `"code-execution-2025-05-22"`

  - `"context-1m-2025-08-07"`

  - `"context-management-2025-06-27"`

  - `"model-context-window-exceeded-2025-08-26"`

  - `"fast-mode-2026-02-01"`

  - `"output-300k-2026-03-24"`

  - `"user-profiles-2026-03-24"`

  - `"user-profiles-2026-08-18"`

  - `"user-profiles-2026-09-04"`

  - `"advisor-tool-2026-03-01"`

  - `"managed-agents-2026-04-01"`

  - `"dreaming-2026-04-21"`

  - `"thinking-token-count-2026-05-13"`

  - `"server-side-fallback-2026-06-01"`

  - `"server-side-fallback-2026-07-01"`

  - `"fallback-credit-2026-06-01"`

  - `"fallback-credit-2026-07-01"`

  - `"agent-memory-2026-07-22"`

  - `"mid-conversation-tool-changes-2026-07-01"`

  - `"compact-2026-01-12"`

  - `"computer-use-2025-11-24"`

  - `"mcp-tunnels-2026-06-22"`

  - `"structured-outputs-2025-11-13"`

  - `"task-budgets-2026-03-13"`

  - `"thinking-display-updates-2026-08-18"`

  - `"mid-conversation-output-config-2026-07-01"`

  - `"thinking-binding-controls-2026-08-01"`

  - `"mid-conversation-system-clear-at-2026-08-21"`

  - `"compact-2026-09-04"`

  - `"inline-tools-2026-09-15"`

  - `"mcp-client-2026-09-15"`

  - `"ce-plugins-2026-09-01"`

  - `"spend-limit-reads-2026-09-26"`

  - `"telemetry-destinations-2026-08-11"`

  - `"webhooks-2026-10-07"`

  - `"admin-user-sign-out-2026-10-08"`

  - `"message-threads-2026-08-12"`

  - `"analytics-usage-cost-2026-08-24"`

  - `"experimental-claude-tag-2026-10-21"`

  - `"admin-ip-allowlist-2026-10-22"`

  - `"ce-claude-code-managed-settings-2026-10-06"`

  - `"ce-connectors-2026-09-16"`

  - `"ce-project-tags-2026-10-09"`

  - `"efs-2026-10-01"`

  - `"google-managed-data-controls-2026-09-01"`

  - `"mcp-client-2026-11-21"`

  - `"platform-efs-attestation-2026-11-05"`

  - `"resumption-2026-10-08"`

  - `"thinking-display-titles-2026-12-01"`

  - `"user-profiles-billing-2026-10-01"`

### Returns

- `data: array of BetaServiceAccountWorkspaceMember`

  - `type: "service_account_workspace_member"`

    default: service_account_workspace_member

  - `created_by_actor_id: string or null`

    Tagged ID (`user_...`/`svac_...`) of the actor who created this membership.

  - `implicit: boolean or null`

    True when this is the implicit default-workspace membership every service account has when no explicit membership exists. Implicit memberships have role `workspace_user` and cannot be removed.

  - `service_account_id: string`

    Tagged service account ID (`svac_...`).

  - `workspace_id: string`

    Tagged workspace ID (`wrkspc_...`).

  - `workspace_role: BetaWorkspaceRole`

    Role of the service account in this workspace. Service accounts cannot hold the `workspace_billing` role.

    - `"workspace_admin"`

    - `"workspace_billing"`

    - `"workspace_developer"`

    - `"workspace_restricted_developer"`

    - `"workspace_user"`

- `next_page: string or null`

  Opaque cursor for the next page, or null if no more results.

### Example

```bash
curl https://api.anthropic.com/v1/organizations/workspaces/$WORKSPACE_ID/service_accounts \
    -H 'anthropic-version: 2026-10-21' \
    -H "Authorization: Bearer $ANTHROPIC_API_KEY"
```

#### Response (200)

```json
{
  "data": [
    {
      "created_by_actor_id": "created_by_actor_id",
      "implicit": true,
      "service_account_id": "service_account_id",
      "type": "service_account_workspace_member",
      "workspace_id": "workspace_id",
      "workspace_role": "workspace_admin"
    }
  ],
  "next_page": "next_page"
}
```

## Create Service Account Workspace Member

**POST** `/v1/organizations/workspaces/{workspace_id}/service_accounts`

**Requires an OAuth access token with the `org:admin` scope**, from `ant auth login --scope org:admin` or a workload identity federation rule; Admin API keys are not accepted. See [Manage WIF with the Admin API](https://platform.claude.com/docs/en/manage-claude/wif-admin-api?sdk=http).

Add a service account to a workspace with the given `workspace_role`.

The role determines what the service account can do in the workspace and
which workspace-scoped permissions it can be granted when authenticating
through federation. Every service account is already an implicit
`workspace_user` member of the default workspace; adding it to that
workspace explicitly assigns the role you choose. If the service account
is already an explicit member of the workspace, the supplied
`workspace_role` replaces its current one. Archived workspaces return
400. Requests to add an archived service account are rejected.
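
As a minimal sketch, the helper below checks the role against the four values this endpoint accepts (service accounts cannot hold `workspace_billing`) and then sends the request. The function name `add_service_account` and the variable `ACCESS_TOKEN` are hypothetical, and the sketch assumes the service account ID needs no JSON escaping.

```bash
# Hypothetical helper: add a service account, or replace its explicit role.
# Assumption: ACCESS_TOKEN holds an OAuth access token with the org:admin scope.
add_service_account() {
  local workspace_id="$1" service_account_id="$2" role="$3"

  # Reject roles outside BetaNoBillingWorkspaceRole before calling the API.
  case "$role" in
    workspace_admin|workspace_developer|workspace_restricted_developer|workspace_user) ;;
    *)
      printf 'unsupported role: %s\n' "$role" >&2
      return 2
      ;;
  esac

  # -d makes this a POST. Assumption: the ID needs no JSON escaping.
  curl -sSf "https://api.anthropic.com/v1/organizations/workspaces/$workspace_id/service_accounts" \
    -H 'Content-Type: application/json' \
    -H 'anthropic-version: 2026-10-21' \
    -H "Authorization: Bearer $ACCESS_TOKEN" \
    -d "{\"service_account_id\": \"$service_account_id\", \"workspace_role\": \"$role\"}"
}
```

Because an existing explicit role is replaced, running `add_service_account "$WORKSPACE_ID" "$SERVICE_ACCOUNT_ID" workspace_developer` twice leaves the account with the same role.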

### Path parameters

- `workspace_id: string`

  ID of the workspace.

### Headers

- `"anthropic-version": optional string`

  The version of the Claude API you want to use.

  See the [versioning documentation](https://platform.claude.com/docs/en/api/versioning?sdk=http) for details and the version history.

- `"anthropic-beta": optional array of AnthropicBeta`

  Optional header to specify the beta version(s) you want to use.

  - `string`

  - `"computer-use-2024-10-22"`

  - `"computer-use-2025-01-24"`

  - `"output-128k-2025-02-19"`

  - `"mcp-client-2025-04-04"`

  - `"mcp-client-2025-11-20"`

  - `"dev-full-thinking-2025-05-14"`

  - `"interleaved-thinking-2025-05-14"`

  - `"code-execution-2025-05-22"`

  - `"context-1m-2025-08-07"`

  - `"context-management-2025-06-27"`

  - `"model-context-window-exceeded-2025-08-26"`

  - `"fast-mode-2026-02-01"`

  - `"output-300k-2026-03-24"`

  - `"user-profiles-2026-03-24"`

  - `"user-profiles-2026-08-18"`

  - `"user-profiles-2026-09-04"`

  - `"advisor-tool-2026-03-01"`

  - `"managed-agents-2026-04-01"`

  - `"dreaming-2026-04-21"`

  - `"thinking-token-count-2026-05-13"`

  - `"server-side-fallback-2026-06-01"`

  - `"server-side-fallback-2026-07-01"`

  - `"fallback-credit-2026-06-01"`

  - `"fallback-credit-2026-07-01"`

  - `"agent-memory-2026-07-22"`

  - `"mid-conversation-tool-changes-2026-07-01"`

  - `"compact-2026-01-12"`

  - `"computer-use-2025-11-24"`

  - `"mcp-tunnels-2026-06-22"`

  - `"structured-outputs-2025-11-13"`

  - `"task-budgets-2026-03-13"`

  - `"thinking-display-updates-2026-08-18"`

  - `"mid-conversation-output-config-2026-07-01"`

  - `"thinking-binding-controls-2026-08-01"`

  - `"mid-conversation-system-clear-at-2026-08-21"`

  - `"compact-2026-09-04"`

  - `"inline-tools-2026-09-15"`

  - `"mcp-client-2026-09-15"`

  - `"ce-plugins-2026-09-01"`

  - `"spend-limit-reads-2026-09-26"`

  - `"telemetry-destinations-2026-08-11"`

  - `"webhooks-2026-10-07"`

  - `"admin-user-sign-out-2026-10-08"`

  - `"message-threads-2026-08-12"`

  - `"analytics-usage-cost-2026-08-24"`

  - `"experimental-claude-tag-2026-10-21"`

  - `"admin-ip-allowlist-2026-10-22"`

  - `"ce-claude-code-managed-settings-2026-10-06"`

  - `"ce-connectors-2026-09-16"`

  - `"ce-project-tags-2026-10-09"`

  - `"efs-2026-10-01"`

  - `"google-managed-data-controls-2026-09-01"`

  - `"mcp-client-2026-11-21"`

  - `"platform-efs-attestation-2026-11-05"`

  - `"resumption-2026-10-08"`

  - `"thinking-display-titles-2026-12-01"`

  - `"user-profiles-billing-2026-10-01"`

### Body parameters

- `service_account_id: string`

  Tagged service account ID to add.

- `workspace_role: BetaNoBillingWorkspaceRole`

  Role to assign to the service account in this workspace.

  - `"workspace_admin"`

  - `"workspace_developer"`

  - `"workspace_restricted_developer"`

  - `"workspace_user"`

### Returns

- `BetaServiceAccountWorkspaceMember object`

  - `type: "service_account_workspace_member"`

    default: service_account_workspace_member

  - `created_by_actor_id: string or null`

    Tagged ID (`user_...`/`svac_...`) of the actor who created this membership.

  - `implicit: boolean or null`

    True when this is the implicit default-workspace membership every service account has when no explicit membership exists. Implicit memberships have role `workspace_user` and cannot be removed.

  - `service_account_id: string`

    Tagged service account ID (`svac_...`).

  - `workspace_id: string`

    Tagged workspace ID (`wrkspc_...`).

  - `workspace_role: BetaWorkspaceRole`

    Role of the service account in this workspace. Service accounts cannot hold the `workspace_billing` role.

    - `"workspace_admin"`

    - `"workspace_billing"`

    - `"workspace_developer"`

    - `"workspace_restricted_developer"`

    - `"workspace_user"`

### Errors

Any method can also return the general [HTTP errors](https://platform.claude.com/docs/en/api/errors?sdk=http).

Each code below is the value of `error.details.error_code` in the response body.

- `sandbox_egress_restricted` (HTTP status 403)

  The request came from a Claude sandbox with restricted network access, and such sandboxes cannot make this request. Send it from outside the sandbox or from a sandbox with unrestricted network access.
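
One way to tell this error apart from other failures is to read both the HTTP status and `error.details.error_code`. The wrapper below is a sketch: the name `call_admin_api`, its return codes, and the variable `ACCESS_TOKEN` are hypothetical, and it assumes `error_code` appears at most once in the response body.

```bash
# Hypothetical wrapper: forward arguments to curl and classify the response.
# Assumption: ACCESS_TOKEN holds an OAuth access token with the org:admin scope.
call_admin_api() {
  local response http_status body error_code

  # -w appends the HTTP status code on its own final line.
  response=$(curl -sS -w '\n%{http_code}' \
    -H 'anthropic-version: 2026-10-21' \
    -H "Authorization: Bearer $ACCESS_TOKEN" \
    "$@") || return 1
  http_status=$(printf '%s\n' "$response" | tail -n 1)
  body=$(printf '%s\n' "$response" | sed '$d')

  if [ "$http_status" = 200 ]; then
    printf '%s\n' "$body"
    return 0
  fi

  # Assumption: error_code appears at most once in the body.
  error_code=$(printf '%s\n' "$body" | sed -n 's/.*"error_code": *"\([^"]*\)".*/\1/p')
  if [ "$http_status" = 403 ] && [ "$error_code" = sandbox_egress_restricted ]; then
    echo 'Blocked by sandbox network restrictions; resend from outside the sandbox.' >&2
    return 3
  fi

  printf 'HTTP %s: %s\n' "$http_status" "$body" >&2
  return 1
}
```

A distinct return code lets a calling script stop instead of retrying, since resending from the same restricted sandbox does not resolve the error.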

### Example

```bash
curl https://api.anthropic.com/v1/organizations/workspaces/$WORKSPACE_ID/service_accounts \
    -H 'Content-Type: application/json' \
    -H 'anthropic-version: 2026-10-21' \
    -H "Authorization: Bearer $ANTHROPIC_API_KEY" \
    -d '{
          "service_account_id": "svac_01SDCCSbTxrXDpWc1phhtcfK",
          "workspace_role": "workspace_admin"
        }'
```

#### Response (200)

```json
{
  "created_by_actor_id": "created_by_actor_id",
  "implicit": true,
  "service_account_id": "service_account_id",
  "type": "service_account_workspace_member",
  "workspace_id": "workspace_id",
  "workspace_role": "workspace_admin"
}
```

## Get Service Account Workspace Member

**GET** `/v1/organizations/workspaces/{workspace_id}/service_accounts/{service_account_id}`

**Requires an OAuth access token with the `org:admin` scope**, from `ant auth login --scope org:admin` or a workload identity federation rule; Admin API keys are not accepted. See [Manage WIF with the Admin API](https://platform.claude.com/docs/en/manage-claude/wif-admin-api?sdk=http).

Retrieve a service account's membership in a workspace.

Returns the membership record, including the service account's
`workspace_role` in this workspace. For the default workspace, the
response is the implicit membership (`implicit: true`) when no explicit
membership exists; otherwise it is the explicit membership with its
assigned role. Archived workspaces return 400, and archived service
accounts return 404.
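
The cases above can be sketched as a small lookup that reports whether a membership is implicit or explicit, along with its role. The function name `describe_membership`, its output strings, and the variable `ACCESS_TOKEN` are hypothetical. A 400 or 404 may have causes other than archival, so the messages only suggest it.

```bash
# Hypothetical helper: print "<implicit|explicit> <role>" for a membership.
# Assumption: ACCESS_TOKEN holds an OAuth access token with the org:admin scope.
describe_membership() {
  local response http_status role

  # -w appends the HTTP status code on its own final line.
  response=$(curl -sS -w '\n%{http_code}' \
    "https://api.anthropic.com/v1/organizations/workspaces/$1/service_accounts/$2" \
    -H 'anthropic-version: 2026-10-21' \
    -H "Authorization: Bearer $ACCESS_TOKEN") || return 1
  http_status=$(printf '%s\n' "$response" | tail -n 1)

  case "$http_status" in
    200)
      role=$(printf '%s\n' "$response" | sed -n 's/.*"workspace_role": *"\([^"]*\)".*/\1/p')
      # `implicit` may be true, false, or null; only true marks the implicit membership.
      if printf '%s\n' "$response" | grep -q '"implicit": *true'; then
        echo "implicit $role"
      else
        echo "explicit $role"
      fi
      ;;
    400) echo 'HTTP 400: the workspace may be archived' >&2; return 1 ;;
    404) echo 'HTTP 404: the service account may be archived' >&2; return 1 ;;
    *) echo "HTTP $http_status" >&2; return 1 ;;
  esac
}
```

Call it as `describe_membership "$WORKSPACE_ID" "$SERVICE_ACCOUNT_ID"`.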

### Path parameters

- `workspace_id: string`

  ID of the workspace.

- `service_account_id: string`

  ID of the service account.

### Headers

- `"anthropic-version": optional string`

  The version of the Claude API you want to use.

  See the [versioning documentation](https://platform.claude.com/docs/en/api/versioning?sdk=http) for details and the version history.

- `"anthropic-beta": optional array of AnthropicBeta`

  Optional header to specify the beta version(s) you want to use.

  - `string`

  - `"computer-use-2024-10-22"`

  - `"computer-use-2025-01-24"`

  - `"output-128k-2025-02-19"`

  - `"mcp-client-2025-04-04"`

  - `"mcp-client-2025-11-20"`

  - `"dev-full-thinking-2025-05-14"`

  - `"interleaved-thinking-2025-05-14"`

  - `"code-execution-2025-05-22"`

  - `"context-1m-2025-08-07"`

  - `"context-management-2025-06-27"`

  - `"model-context-window-exceeded-2025-08-26"`

  - `"fast-mode-2026-02-01"`

  - `"output-300k-2026-03-24"`

  - `"user-profiles-2026-03-24"`

  - `"user-profiles-2026-08-18"`

  - `"user-profiles-2026-09-04"`

  - `"advisor-tool-2026-03-01"`

  - `"managed-agents-2026-04-01"`

  - `"dreaming-2026-04-21"`

  - `"thinking-token-count-2026-05-13"`

  - `"server-side-fallback-2026-06-01"`

  - `"server-side-fallback-2026-07-01"`

  - `"fallback-credit-2026-06-01"`

  - `"fallback-credit-2026-07-01"`

  - `"agent-memory-2026-07-22"`

  - `"mid-conversation-tool-changes-2026-07-01"`

  - `"compact-2026-01-12"`

  - `"computer-use-2025-11-24"`

  - `"mcp-tunnels-2026-06-22"`

  - `"structured-outputs-2025-11-13"`

  - `"task-budgets-2026-03-13"`

  - `"thinking-display-updates-2026-08-18"`

  - `"mid-conversation-output-config-2026-07-01"`

  - `"thinking-binding-controls-2026-08-01"`

  - `"mid-conversation-system-clear-at-2026-08-21"`

  - `"compact-2026-09-04"`

  - `"inline-tools-2026-09-15"`

  - `"mcp-client-2026-09-15"`

  - `"ce-plugins-2026-09-01"`

  - `"spend-limit-reads-2026-09-26"`

  - `"telemetry-destinations-2026-08-11"`

  - `"webhooks-2026-10-07"`

  - `"admin-user-sign-out-2026-10-08"`

  - `"message-threads-2026-08-12"`

  - `"analytics-usage-cost-2026-08-24"`

  - `"experimental-claude-tag-2026-10-21"`

  - `"admin-ip-allowlist-2026-10-22"`

  - `"ce-claude-code-managed-settings-2026-10-06"`

  - `"ce-connectors-2026-09-16"`

  - `"ce-project-tags-2026-10-09"`

  - `"efs-2026-10-01"`

  - `"google-managed-data-controls-2026-09-01"`

  - `"mcp-client-2026-11-21"`

  - `"platform-efs-attestation-2026-11-05"`

  - `"resumption-2026-10-08"`

  - `"thinking-display-titles-2026-12-01"`

  - `"user-profiles-billing-2026-10-01"`

### Returns

- `BetaServiceAccountWorkspaceMember object`

  - `type: "service_account_workspace_member"`

    default: service_account_workspace_member

  - `created_by_actor_id: string or null`

    Tagged ID (`user_...`/`svac_...`) of the actor who created this membership.

  - `implicit: boolean or null`

    True when this is the implicit default-workspace membership every service account has when no explicit membership exists. Implicit memberships have role `workspace_user` and cannot be removed.

  - `service_account_id: string`

    Tagged service account ID (`svac_...`).

  - `workspace_id: string`

    Tagged workspace ID (`wrkspc_...`).

  - `workspace_role: BetaWorkspaceRole`

    Role of the service account in this workspace. Service accounts cannot hold the `workspace_billing` role.

    - `"workspace_admin"`

    - `"workspace_billing"`

    - `"workspace_developer"`

    - `"workspace_restricted_developer"`

    - `"workspace_user"`

### Example

```bash
curl https://api.anthropic.com/v1/organizations/workspaces/$WORKSPACE_ID/service_accounts/$SERVICE_ACCOUNT_ID \
    -H 'anthropic-version: 2026-10-21' \
    -H "Authorization: Bearer $ANTHROPIC_API_KEY"
```

#### Response (200)

```json
{
  "created_by_actor_id": "created_by_actor_id",
  "implicit": true,
  "service_account_id": "service_account_id",
  "type": "service_account_workspace_member",
  "workspace_id": "workspace_id",
  "workspace_role": "workspace_admin"
}
```

## Update Service Account Workspace Member

**POST** `/v1/organizations/workspaces/{workspace_id}/service_accounts/{service_account_id}`

**Requires an OAuth access token with the `org:admin` scope**, from `ant auth login --scope org:admin` or a workload identity federation rule; Admin API keys are not accepted. See [Manage WIF with the Admin API](https://platform.claude.com/docs/en/manage-claude/wif-admin-api?sdk=http).

Change a service account's role in a workspace.

The new `workspace_role` replaces the current one. Only explicit
memberships can be updated; to set a role on the implicit
default-workspace membership, add the service account explicitly with
`POST /v1/organizations/workspaces/{workspace_id}/service_accounts`.
Archived workspaces return 400. Requests to update an archived service
account are rejected.
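
A script that changes roles has to pick the right endpoint for implicit memberships. The following is a minimal sketch that reads the membership first and then chooses. The function name `set_workspace_role` and the variable `ACCESS_TOKEN` are hypothetical, and the sketch assumes the ID and role need no JSON escaping.

```bash
# Hypothetical helper: set a role on either an implicit or an explicit membership.
# Assumption: ACCESS_TOKEN holds an OAuth access token with the org:admin scope.
set_workspace_role() {
  local base="https://api.anthropic.com/v1/organizations/workspaces/$1/service_accounts"
  local service_account_id="$2" role="$3" current url payload

  # Fetch the current membership; -f makes curl fail on HTTP errors.
  current=$(curl -sSf "$base/$service_account_id" \
    -H 'anthropic-version: 2026-10-21' \
    -H "Authorization: Bearer $ACCESS_TOKEN") || return 1

  # Assumption: the ID and role need no JSON escaping.
  if printf '%s\n' "$current" | grep -q '"implicit": *true'; then
    # Implicit membership: add the service account explicitly.
    url="$base"
    payload="{\"service_account_id\": \"$service_account_id\", \"workspace_role\": \"$role\"}"
  else
    # Explicit membership: update it in place.
    url="$base/$service_account_id"
    payload="{\"workspace_role\": \"$role\"}"
  fi

  curl -sSf "$url" \
    -H 'Content-Type: application/json' \
    -H 'anthropic-version: 2026-10-21' \
    -H "Authorization: Bearer $ACCESS_TOKEN" \
    -d "$payload"
}
```

The create endpoint alone would also replace an existing role, but it adds the service account to workspaces where it is not yet a member. Reading the membership first means the sketch stops without writing when that lookup fails.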

### Path parameters

- `workspace_id: string`

  ID of the workspace.

- `service_account_id: string`

  ID of the service account.

### Headers

- `"anthropic-version": optional string`

  The version of the Claude API you want to use.

  See the [versioning documentation](https://platform.claude.com/docs/en/api/versioning?sdk=http) for details and the version history.

- `"anthropic-beta": optional array of AnthropicBeta`

  Optional header to specify the beta version(s) you want to use.

  - `string`

  - `"computer-use-2024-10-22"`

  - `"computer-use-2025-01-24"`

  - `"output-128k-2025-02-19"`

  - `"mcp-client-2025-04-04"`

  - `"mcp-client-2025-11-20"`

  - `"dev-full-thinking-2025-05-14"`

  - `"interleaved-thinking-2025-05-14"`

  - `"code-execution-2025-05-22"`

  - `"context-1m-2025-08-07"`

  - `"context-management-2025-06-27"`

  - `"model-context-window-exceeded-2025-08-26"`

  - `"fast-mode-2026-02-01"`

  - `"output-300k-2026-03-24"`

  - `"user-profiles-2026-03-24"`

  - `"user-profiles-2026-08-18"`

  - `"user-profiles-2026-09-04"`

  - `"advisor-tool-2026-03-01"`

  - `"managed-agents-2026-04-01"`

  - `"dreaming-2026-04-21"`

  - `"thinking-token-count-2026-05-13"`

  - `"server-side-fallback-2026-06-01"`

  - `"server-side-fallback-2026-07-01"`

  - `"fallback-credit-2026-06-01"`

  - `"fallback-credit-2026-07-01"`

  - `"agent-memory-2026-07-22"`

  - `"mid-conversation-tool-changes-2026-07-01"`

  - `"compact-2026-01-12"`

  - `"computer-use-2025-11-24"`

  - `"mcp-tunnels-2026-06-22"`

  - `"structured-outputs-2025-11-13"`

  - `"task-budgets-2026-03-13"`

  - `"thinking-display-updates-2026-08-18"`

  - `"mid-conversation-output-config-2026-07-01"`

  - `"thinking-binding-controls-2026-08-01"`

  - `"mid-conversation-system-clear-at-2026-08-21"`

  - `"compact-2026-09-04"`

  - `"inline-tools-2026-09-15"`

  - `"mcp-client-2026-09-15"`

  - `"ce-plugins-2026-09-01"`

  - `"spend-limit-reads-2026-09-26"`

  - `"telemetry-destinations-2026-08-11"`

  - `"webhooks-2026-10-07"`

  - `"admin-user-sign-out-2026-10-08"`

  - `"message-threads-2026-08-12"`

  - `"analytics-usage-cost-2026-08-24"`

  - `"experimental-claude-tag-2026-10-21"`

  - `"admin-ip-allowlist-2026-10-22"`

  - `"ce-claude-code-managed-settings-2026-10-06"`

  - `"ce-connectors-2026-09-16"`

  - `"ce-project-tags-2026-10-09"`

  - `"efs-2026-10-01"`

  - `"google-managed-data-controls-2026-09-01"`

  - `"mcp-client-2026-11-21"`

  - `"platform-efs-attestation-2026-11-05"`

  - `"resumption-2026-10-08"`

  - `"thinking-display-titles-2026-12-01"`

  - `"user-profiles-billing-2026-10-01"`

### Body parameters

- `workspace_role: BetaNoBillingWorkspaceRole`

  New role for the service account in this workspace.

  - `"workspace_admin"`

  - `"workspace_developer"`

  - `"workspace_restricted_developer"`

  - `"workspace_user"`

### Returns

- `BetaServiceAccountWorkspaceMember object`

  - `type: "service_account_workspace_member"`

    default: service_account_workspace_member

  - `created_by_actor_id: string or null`

    Tagged ID (`user_...`/`svac_...`) of the actor who created this membership.

  - `implicit: boolean or null`

    True when this is the implicit default-workspace membership every service account has when no explicit membership exists. Implicit memberships have role `workspace_user` and cannot be removed.

  - `service_account_id: string`

    Tagged service account ID (`svac_...`).

  - `workspace_id: string`

    Tagged workspace ID (`wrkspc_...`).

  - `workspace_role: BetaWorkspaceRole`

    Role of the service account in this workspace. Service accounts cannot hold the `workspace_billing` role.

    - `"workspace_admin"`

    - `"workspace_billing"`

    - `"workspace_developer"`

    - `"workspace_restricted_developer"`

    - `"workspace_user"`

### Errors

Any method can also return the general [HTTP errors](https://platform.claude.com/docs/en/api/errors?sdk=http).

Each code below is the value of `error.details.error_code` in the response body.

- `sandbox_egress_restricted` (HTTP status 403)

  The request came from a Claude sandbox with restricted network access, and such sandboxes cannot make this request. Send it from outside the sandbox or from a sandbox with unrestricted network access.

### Example

```bash
curl https://api.anthropic.com/v1/organizations/workspaces/$WORKSPACE_ID/service_accounts/$SERVICE_ACCOUNT_ID \
    -H 'Content-Type: application/json' \
    -H 'anthropic-version: 2026-10-21' \
    -H "Authorization: Bearer $ANTHROPIC_API_KEY" \
    -d '{
          "workspace_role": "workspace_admin"
        }'
```

#### Response (200)

```json
{
  "created_by_actor_id": "created_by_actor_id",
  "implicit": true,
  "service_account_id": "service_account_id",
  "type": "service_account_workspace_member",
  "workspace_id": "workspace_id",
  "workspace_role": "workspace_admin"
}
```

## Delete Service Account Workspace Member

**DELETE** `/v1/organizations/workspaces/{workspace_id}/service_accounts/{service_account_id}`

**Requires an OAuth access token with the `org:admin` scope**, from `ant auth login --scope org:admin` or a workload identity federation rule; Admin API keys are not accepted. See [Manage WIF with the Admin API](https://platform.claude.com/docs/en/manage-claude/wif-admin-api?sdk=http).

Remove a service account from a workspace.

Removal is idempotent: the request returns 200 even if the membership was
already removed. Deleting the implicit default-workspace membership
returns 200 but is a no-op, so the membership persists. Deleting an
explicit default-workspace membership reverts the service account to the
implicit `workspace_user` membership. Archived workspaces return 400.
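
Because a 200 response does not mean the service account lost access to the default workspace, a script can read the membership back after deleting it. The function name `remove_and_check`, its output strings, and the variable `ACCESS_TOKEN` are hypothetical.

```bash
# Hypothetical helper: delete a membership, then report whether the implicit membership remains.
# Assumption: ACCESS_TOKEN holds an OAuth access token with the org:admin scope.
remove_and_check() {
  local url="https://api.anthropic.com/v1/organizations/workspaces/$1/service_accounts/$2"
  local response http_status

  # Discard the delete response; -f makes curl fail on HTTP errors.
  curl -sSf -o /dev/null -X DELETE "$url" \
    -H 'anthropic-version: 2026-10-21' \
    -H "Authorization: Bearer $ACCESS_TOKEN" || return 1

  # Read the membership back, with the status code on the final line.
  response=$(curl -sS -w '\n%{http_code}' "$url" \
    -H 'anthropic-version: 2026-10-21' \
    -H "Authorization: Bearer $ACCESS_TOKEN") || return 1
  http_status=$(printf '%s\n' "$response" | tail -n 1)

  if [ "$http_status" = 200 ] && printf '%s\n' "$response" | grep -q '"implicit": *true'; then
    echo 'implicit membership remains'
  else
    echo "no implicit membership returned: HTTP $http_status"
  fi
}
```

Call it as `remove_and_check "$WORKSPACE_ID" "$SERVICE_ACCOUNT_ID"`.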

### Path parameters

- `workspace_id: string`

  ID of the workspace.

- `service_account_id: string`

  ID of the service account.

### Headers

- `"anthropic-version": optional string`

  The version of the Claude API you want to use.

  See the [versioning documentation](https://platform.claude.com/docs/en/api/versioning?sdk=http) for details and the version history.

- `"anthropic-beta": optional array of AnthropicBeta`

  Optional header to specify the beta version(s) you want to use.

  - `string`

  - `"computer-use-2024-10-22"`

  - `"computer-use-2025-01-24"`

  - `"output-128k-2025-02-19"`

  - `"mcp-client-2025-04-04"`

  - `"mcp-client-2025-11-20"`

  - `"dev-full-thinking-2025-05-14"`

  - `"interleaved-thinking-2025-05-14"`

  - `"code-execution-2025-05-22"`

  - `"context-1m-2025-08-07"`

  - `"context-management-2025-06-27"`

  - `"model-context-window-exceeded-2025-08-26"`

  - `"fast-mode-2026-02-01"`

  - `"output-300k-2026-03-24"`

  - `"user-profiles-2026-03-24"`

  - `"user-profiles-2026-08-18"`

  - `"user-profiles-2026-09-04"`

  - `"advisor-tool-2026-03-01"`

  - `"managed-agents-2026-04-01"`

  - `"dreaming-2026-04-21"`

  - `"thinking-token-count-2026-05-13"`

  - `"server-side-fallback-2026-06-01"`

  - `"server-side-fallback-2026-07-01"`

  - `"fallback-credit-2026-06-01"`

  - `"fallback-credit-2026-07-01"`

  - `"agent-memory-2026-07-22"`

  - `"mid-conversation-tool-changes-2026-07-01"`

  - `"compact-2026-01-12"`

  - `"computer-use-2025-11-24"`

  - `"mcp-tunnels-2026-06-22"`

  - `"structured-outputs-2025-11-13"`

  - `"task-budgets-2026-03-13"`

  - `"thinking-display-updates-2026-08-18"`

  - `"mid-conversation-output-config-2026-07-01"`

  - `"thinking-binding-controls-2026-08-01"`

  - `"mid-conversation-system-clear-at-2026-08-21"`

  - `"compact-2026-09-04"`

  - `"inline-tools-2026-09-15"`

  - `"mcp-client-2026-09-15"`

  - `"ce-plugins-2026-09-01"`

  - `"spend-limit-reads-2026-09-26"`

  - `"telemetry-destinations-2026-08-11"`

  - `"webhooks-2026-10-07"`

  - `"admin-user-sign-out-2026-10-08"`

  - `"message-threads-2026-08-12"`

  - `"analytics-usage-cost-2026-08-24"`

  - `"experimental-claude-tag-2026-10-21"`

  - `"admin-ip-allowlist-2026-10-22"`

  - `"ce-claude-code-managed-settings-2026-10-06"`

  - `"ce-connectors-2026-09-16"`

  - `"ce-project-tags-2026-10-09"`

  - `"efs-2026-10-01"`

  - `"google-managed-data-controls-2026-09-01"`

  - `"mcp-client-2026-11-21"`

  - `"platform-efs-attestation-2026-11-05"`

  - `"resumption-2026-10-08"`

  - `"thinking-display-titles-2026-12-01"`

  - `"user-profiles-billing-2026-10-01"`

### Returns

- `type: "service_account_workspace_member_deleted"`

  default: service_account_workspace_member_deleted

- `service_account_id: string`

  Tagged service account ID (`svac_...`) named in the delete request. Removal is idempotent; see the endpoint description for the implicit-membership no-op.

- `workspace_id: string`

  Tagged workspace ID (`wrkspc_...`) named in the delete request.

### Errors

Any method can also return the general [HTTP errors](https://platform.claude.com/docs/en/api/errors?sdk=http).

Each code below is the value of `error.details.error_code` in the response body.

- `sandbox_egress_restricted` (HTTP status 403)

  The request came from a Claude sandbox with restricted network access, and such sandboxes cannot make this request. Send it from outside the sandbox or from a sandbox with unrestricted network access.

### Example

```bash
curl https://api.anthropic.com/v1/organizations/workspaces/$WORKSPACE_ID/service_accounts/$SERVICE_ACCOUNT_ID \
    -X DELETE \
    -H 'anthropic-version: 2026-10-21' \
    -H "Authorization: Bearer $ANTHROPIC_API_KEY"
```

#### Response (200)

```json
{
  "service_account_id": "service_account_id",
  "type": "service_account_workspace_member_deleted",
  "workspace_id": "workspace_id"
}
```

## Domain types

### Service Account Remove Response

- `ServiceAccountRemoveResponse object`

  - `type: "service_account_workspace_member_deleted"`

    default: service_account_workspace_member_deleted

  - `service_account_id: string`

    Tagged service account ID (`svac_...`) named in the delete request. Removal is idempotent; see the endpoint description for the implicit-membership no-op.

  - `workspace_id: string`

    Tagged workspace ID (`wrkspc_...`) named in the delete request.